---
title: API overview
url: https://platform.claude.com/docs/en/api/overview
description: Understand the Claude API's available endpoints, authentication headers, client SDKs, pagination, rate limits, and cloud platform access options.
---

The Claude API is a RESTful API at `https://api.anthropic.com` that lets your own code use Claude models and Claude Managed Agents. For example, your code can send messages to Claude or run agent sessions in managed cloud sandboxes.

<Note>
  **New to Claude?** For direct model access, start with [Get started with Claude](https://platform.claude.com/docs/en/get-started) and [Using the Messages API](https://platform.claude.com/docs/en/build-with-claude/working-with-messages). For managed agent infrastructure, see [Get started with Claude Managed Agents](https://platform.claude.com/docs/en/managed-agents/quickstart).
</Note>

## Prerequisites

To use the Claude API, you need:

* A [Claude Console account](https://platform.claude.com/)
* A way to authenticate (see [Authentication](https://platform.claude.com/docs/en/manage-claude/authentication))

For step-by-step setup instructions, see [Get started with Claude](https://platform.claude.com/docs/en/get-started). To try the API in your browser first, use the [playground in the Claude Console](https://platform.claude.com/playground) (`platform.claude.com/playground`).

## Available APIs

The Claude API includes the following APIs:

* **[Messages API](https://platform.claude.com/docs/en/api/messages/create):** Send messages to Claude for conversational interactions (`POST /v1/messages`)
* **[Message Batches API](https://platform.claude.com/docs/en/api/messages/batches/create):** Process large volumes of Messages requests asynchronously with a 50 percent cost reduction (`POST /v1/messages/batches`)
* **[Token Counting API](https://platform.claude.com/docs/en/api/messages/count_tokens):** Count tokens in a message before sending to manage costs and rate limits (`POST /v1/messages/count_tokens`)
* **[Models API](https://platform.claude.com/docs/en/api/models/list):** List available Claude models and their details (`GET /v1/models`)
* **[Files API](https://platform.claude.com/docs/en/api/files/upload):** Upload and manage files for use across multiple API calls (`POST /v1/files`, `GET /v1/files`)
* **[Skills API](https://platform.claude.com/docs/en/api/skills/create):** Create and manage custom agent skills (`POST /v1/skills`, `GET /v1/skills`)

The following APIs are in beta:

* **[Agents API](https://platform.claude.com/docs/en/managed-agents/agent-setup):** Define reusable, versioned agent configurations for Claude Managed Agents (`POST /v1/agents`, `GET /v1/agents`)
* **[Sessions API](https://platform.claude.com/docs/en/managed-agents/sessions):** Run stateful agent sessions in managed cloud sandboxes (`POST /v1/sessions`, `GET /v1/sessions/{id}/events/stream`)
* **[Environments API](https://platform.claude.com/docs/en/managed-agents/environments):** Configure sandbox templates for agent sessions (`POST /v1/environments`, `GET /v1/environments`)

For every endpoint, parameter, and response schema, see the API reference pages listed in the navigation. To access beta features, see [Beta headers](https://platform.claude.com/docs/en/api/beta-headers).
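
The Messages, Token Counting, and Message Batches APIs work with closely related request bodies. The following minimal sketch builds one body for each endpoint without sending anything. The field names (`model`, `max_tokens`, `messages`, `requests`, `custom_id`, `params`) are assumptions to confirm against each endpoint's reference page, the model ID is a placeholder, and `message_params` is a hypothetical helper.

```python
import json

MODEL = "your-model-id"  # placeholder: use an ID returned by GET /v1/models
prompts = ["Summarize this report.", "Translate this sentence."]


def message_params(prompt: str) -> dict:
    """Hypothetical helper: build an assumed minimal Messages request body."""
    return {
        "model": MODEL,
        "max_tokens": 1024,
        "messages": [{"role": "user", "content": prompt}],
    }


# POST /v1/messages: one request, one response.
single_body = message_params(prompts[0])

# POST /v1/messages/count_tokens: the same input, with no output limit (assumed shape).
count_body = {"model": single_body["model"], "messages": single_body["messages"]}

# POST /v1/messages/batches: many Messages requests, each tagged with an ID
# you choose so you can match results to requests later (assumed shape).
batch_body = {
    "requests": [
        {"custom_id": f"req-{index}", "params": message_params(prompt)}
        for index, prompt in enumerate(prompts)
    ]
}

print(json.dumps(batch_body, indent=2))
```

Building all three bodies from one function keeps the tokens you count consistent with the request you eventually send.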

## Authentication

Choose how to authenticate by where your code runs:

* **On your own computer:** [Sign in with the CLI](https://platform.claude.com/docs/en/manage-claude/authentication#sign-in-with-the-cli) by running `ant auth login`. The linked section also shows how to get an access token and send it in a direct HTTP request.
* **In CI or on a server with an identity provider:** Use [Workload Identity Federation](https://platform.claude.com/docs/en/manage-claude/workload-identity-federation). Its [Construct the SDK client](https://platform.claude.com/docs/en/manage-claude/workload-identity-federation#construct-the-sdk-client) section shows how to get an access token and send it in a direct HTTP request.
* **Anywhere else:** For other methods, such as App Attest for an iOS or macOS app or a Developer API key, see [Authentication](https://platform.claude.com/docs/en/manage-claude/authentication). To create a key, see [Get your Claude API key](https://platform.claude.com/docs/en/get-api-key).

To manage an organization through the Admin API or the Compliance API, see [Admin API keys and tokens](https://platform.claude.com/docs/en/manage-claude/admin-api-keys).

For direct HTTP requests that call Claude, send these headers:

| Header | Value | Required |
| ----- | ----- | ----- |
| `Authorization` | `Bearer <token>`, where `<token>` is an access token or a Developer API key | Yes, unless `x-api-key` is set |
| `x-api-key` | A Developer API key. Legacy fallback for `Authorization`. Access tokens don’t go in this header. | No |
| `anthropic-workspace-id` | ID of the workspace the request runs in (for example, `wrkspc_01AbCdEfGhJkLmNpQrStUvWx`). See [Select a workspace](https://platform.claude.com/docs/en/manage-claude/api-keys#select-a-workspace) on the Developer API keys page. | Yes, with a Developer API key scoped to the organization |
| `anthropic-version` | API version (for example, `2026-10-21`) | Yes |
| `content-type` | `application/json` | Yes |
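
The header rules in the table can be sketched with the Python standard library. This example builds a `POST /v1/messages` request but doesn't send it. The `build_headers` helper is hypothetical, the token and model ID are placeholders, the body fields are assumptions, and the version and workspace ID are the example values from the table.

```python
import json
import urllib.request
from typing import Optional


def build_headers(token: str, version: str, workspace_id: Optional[str] = None) -> dict:
    """Hypothetical helper: assemble the headers for a direct HTTP request."""
    headers = {
        # Accepts either an access token or a Developer API key.
        "Authorization": f"Bearer {token}",
        "anthropic-version": version,
        "content-type": "application/json",
    }
    # Needed with a Developer API key scoped to the organization.
    if workspace_id is not None:
        headers["anthropic-workspace-id"] = workspace_id
    return headers


# Assumed minimal body; "your-model-id" is a placeholder.
body = {
    "model": "your-model-id",
    "max_tokens": 1024,
    "messages": [{"role": "user", "content": "Hello, Claude"}],
}

request = urllib.request.Request(
    "https://api.anthropic.com/v1/messages",
    data=json.dumps(body).encode("utf-8"),
    headers=build_headers("YOUR_TOKEN", "2026-10-21", "wrkspc_01AbCdEfGhJkLmNpQrStUvWx"),
    method="POST",
)
# With a real token and model ID, urllib.request.urlopen(request) would send it.
```

The sketch uses `Authorization` rather than `x-api-key` because `Authorization` works for both credential types.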

The [client SDKs](https://platform.claude.com/docs/en/api/overview#client-sdks) send the authentication, version, and content-type headers for you. With a Developer API key scoped to the organization, you still pass `anthropic-workspace-id` yourself.

For API versioning details, see [API versions](https://platform.claude.com/docs/en/api/versioning).

On a [cloud platform](https://platform.claude.com/docs/en/api/overview#claude-api-vs-cloud-platforms), use that platform’s own credentials.

## Client SDKs

Anthropic provides official SDKs that take care of authentication, request formatting, and error handling, so you don’t have to build raw HTTP requests yourself.

**Benefits:**

* Automatic header management (authentication, `anthropic-version`, `content-type`)
* Type-safe request and response handling
* Built-in retry logic and error handling
* Streaming support
* Request timeouts and connection management
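
To show the kind of work built-in retry logic saves you, here is a minimal sketch of retries with exponential backoff and random jitter. It is a generic illustration, not the SDKs' actual retry policy: `TransientError`, `with_retries`, and the default retry count and delay are all hypothetical.

```python
import random
import time
from typing import Callable, TypeVar

T = TypeVar("T")


class TransientError(Exception):
    """Hypothetical error for a failure that may succeed on a later attempt."""


def with_retries(
    call: Callable[[], T],
    max_retries: int = 2,  # assumed default
    base_delay: float = 0.5,  # assumed default, in seconds
    sleep: Callable[[float], None] = time.sleep,
) -> T:
    attempt = 0
    while True:
        try:
            return call()
        except TransientError:
            if attempt == max_retries:
                raise  # out of retries: surface the last error
            # Wait a random time up to a ceiling that doubles on each attempt.
            sleep(random.uniform(0, base_delay * 2**attempt))
            attempt += 1


attempts = []


def flaky_call() -> str:
    """Stand-in for an API call that fails twice, then succeeds."""
    attempts.append(len(attempts))
    if len(attempts) < 3:
        raise TransientError
    return "ok"


# Skip real waiting in this demo by passing a no-op sleep function.
result = with_retries(flaky_call, sleep=lambda seconds: None)
print(result)  # ok
```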

For a list of client SDKs, see [SDKs, CLI, and libraries](https://platform.claude.com/docs/en/cli-sdks-libraries/overview).

## Claude API versus cloud platforms

Claude is available through the first-party Claude API and through cloud platforms. Choose based on your infrastructure, feature availability, compliance requirements, and pricing preferences.

### Claude API

* **Direct access** to the latest models and features
* **Anthropic billing and support**
* **Best for:** New integrations, full feature access, direct relationship with Anthropic

### Cloud platform APIs

Access Claude through AWS, Google Cloud, or Microsoft Azure:

* **Integrated** with cloud provider billing and IAM
* **Feature availability varies by platform:** See each platform’s page for feature availability and timing.
  * Anthropic-operated platforms include [Claude Platform on AWS](https://platform.claude.com/docs/en/build-with-claude/claude-platform-on-aws), [Claude Models on Google Cloud (Anthropic managed)](https://platform.claude.com/docs/en/build-with-claude/claude-models-on-google-cloud/anthropic-managed), and [Microsoft Foundry](https://platform.claude.com/docs/en/build-with-claude/claude-in-microsoft-foundry).
  * Partner-operated platforms include Claude Models on Google Cloud (Google managed) and Amazon Bedrock.
* **Best for:** Existing cloud commitments, specific compliance requirements, consolidated cloud billing

| Platform | Provider | Documentation |
| ----- | ----- | ----- |
| Claude Models on Google Cloud (Google managed) | Google Cloud | [Claude Models on Google Cloud (Google managed)](https://platform.claude.com/docs/en/build-with-claude/claude-models-on-google-cloud/google-managed) |
| Amazon Bedrock | AWS | [Claude in Amazon Bedrock (`bedrock-mantle`)](https://platform.claude.com/docs/en/build-with-claude/claude-in-amazon-bedrock) and [Claude on Amazon Bedrock (`bedrock-runtime`)](https://platform.claude.com/docs/en/build-with-claude/claude-on-amazon-bedrock-legacy) |
| Claude Platform on AWS | AWS (Anthropic-operated) | [Claude Platform on AWS](https://platform.claude.com/docs/en/build-with-claude/claude-platform-on-aws) |
| Claude Models on Google Cloud (Anthropic managed) | Google Cloud (Anthropic-operated) | [Claude Models on Google Cloud (Anthropic managed)](https://platform.claude.com/docs/en/build-with-claude/claude-models-on-google-cloud/anthropic-managed) |
| Microsoft Foundry | Microsoft Azure (Anthropic-operated) | [Claude in Microsoft Foundry](https://platform.claude.com/docs/en/build-with-claude/claude-in-microsoft-foundry) |

<Note>
  Claude Managed Agents is available through the first-party Claude API, [Amazon Bedrock](https://platform.claude.com/docs/en/managed-agents/amazon-bedrock), [Claude Platform on AWS](https://platform.claude.com/docs/en/build-with-claude/claude-platform-on-aws), and [Claude Models on Google Cloud (Anthropic managed)](https://platform.claude.com/docs/en/build-with-claude/claude-models-on-google-cloud/anthropic-managed). For feature availability across platforms, see the [Features overview](https://platform.claude.com/docs/en/build-with-claude/overview).
</Note>

## Request and response format

### Request size limits

The first-party Claude API enforces these request size limits:

| Endpoint | Maximum request size |
| ----- | ----- |
| Messages API, Token Counting API | 128 MB |
| Message Batches API (see [Batch processing](https://platform.claude.com/docs/en/build-with-claude/batch-processing)) | 256 MB |
| [Files API](https://platform.claude.com/docs/en/build-with-claude/files) | 500 MB |
| Sessions API, Agents API, Environments API | 32 MB |

A request that exceeds its endpoint’s limit returns a 413 `request_too_large` error.

<Note>
  Cloud platforms have their own request size limits. Among partner-operated platforms, Amazon Bedrock limits requests to 20 MB, and Claude Models on Google Cloud (Google managed) limits requests to 30 MB. Claude Platform on AWS, Claude Models on Google Cloud (Anthropic managed), and Microsoft Foundry support Messages and Token Counting requests of up to 32 MB. Consult your platform’s documentation for current values.
</Note>
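
Because the limits differ by platform, you can check a Messages request's size before you send it. This minimal sketch uses the limits listed on this page. The platform keys and helper functions are hypothetical, and it assumes 1 MB means 1,000,000 bytes, the stricter of the two common readings.

```python
import json

MB = 1_000_000  # assumption: decimal megabytes

# Messages request limits from this page; the keys are hypothetical labels.
MESSAGES_LIMITS = {
    "claude_api": 128 * MB,
    "bedrock": 20 * MB,
    "google_cloud_google_managed": 30 * MB,
    "claude_platform_on_aws": 32 * MB,
    "google_cloud_anthropic_managed": 32 * MB,
    "microsoft_foundry": 32 * MB,
}


def body_size(body: dict) -> int:
    """Return the size in bytes of the JSON-encoded request body."""
    return len(json.dumps(body).encode("utf-8"))


def platforms_over_limit(size_bytes: int) -> list:
    """List the platforms whose limit is smaller than the given size."""
    return [name for name, limit in MESSAGES_LIMITS.items() if size_bytes > limit]


print(platforms_over_limit(25 * MB))  # ['bedrock']
```

Measure the encoded bytes rather than the character count, because JSON escaping and multibyte characters change the size on the wire.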

### Response headers

The Claude API includes the following headers in its responses:

| Header | Description |
| ----- | ----- |
| `request-id` | A globally unique identifier for the request, such as `req_018EeWyXxfu5pfWkrYcMdjWG`. Include it when you contact support about a specific request. See [Request ID](https://platform.claude.com/docs/en/api/errors#request-id). |
| `anthropic-organization-id` | The ID of the organization that the request’s credential belongs to. |
| `anthropic-workspace-id` | The ID of the workspace that the request’s credential resolved to, such as `wrkspc_01AbCdEfGhJkLmNpQrStUvWx`. |

The `anthropic-workspace-id` header is present even when the workspace is your organization’s default workspace.

For the rate limit headers, see [Response headers](https://platform.claude.com/docs/en/api/rate-limits#response-headers) in Rate limits. For examples that read a response header by name with each SDK, see [Identify the workspace behind an API response](https://platform.claude.com/docs/en/manage-claude/workspaces#identify-the-workspace-behind-an-api-response) on the Workspaces page.

<Note>
  Claude Platform on AWS adds an AWS request ID (`x-amzn-requestid`) alongside the standard `request-id` header. See [Request IDs](https://platform.claude.com/docs/en/build-with-claude/claude-platform-on-aws#request-ids) for the dual-ID handling pattern.
</Note>
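
Logging these headers gives you the IDs to quote in a support request. The following minimal sketch collects them from any header mapping. The `request_context` helper is hypothetical, and the sample headers reuse the example IDs from this page.

```python
from typing import Mapping

# Claude Platform on AWS adds x-amzn-requestid alongside request-id.
TRACE_HEADERS = (
    "request-id",
    "anthropic-organization-id",
    "anthropic-workspace-id",
    "x-amzn-requestid",
)


def request_context(headers: Mapping[str, str]) -> dict:
    """Hypothetical helper: pick out the identifying headers that are present."""
    # HTTP header names are case-insensitive, so normalize before looking up.
    lowered = {name.lower(): value for name, value in headers.items()}
    return {name: lowered[name] for name in TRACE_HEADERS if name in lowered}


sample_headers = {
    "Request-Id": "req_018EeWyXxfu5pfWkrYcMdjWG",
    "anthropic-workspace-id": "wrkspc_01AbCdEfGhJkLmNpQrStUvWx",
    "content-type": "application/json",
}

context = request_context(sample_headers)
print(context["request-id"])  # req_018EeWyXxfu5pfWkrYcMdjWG
```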

## Pagination

List endpoints return results in pages. Each response holds one page of results in a `data` array. Many list endpoints use the `page` and `next_page` cursors described in the following table.

| Name | Location | Description |
| ----- | ----- | ----- |
| `limit` | Query parameter | Maximum number of items to return per page. |
| `page` | Query parameter | Opaque cursor from a previous response. Pass a `next_page` or `prev_page` value here to fetch the adjacent page. |
| `order` | Query parameter | Sort direction for the results (`asc` or `desc`), on list endpoints that support sorting. A `page` cursor is only valid with the `order` it was created with. |
| `next_page` | Response field | Cursor for the next page, or `null` if there are no more results. |
| `prev_page` | Response field | Cursor for the previous page, or `null` on the first page. Only `GET /v1/sessions` returns this field. |
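
A forward loop over these cursors can be sketched as follows. The `fetch_page` argument is a hypothetical stand-in for a function that sends the query parameters to a list endpoint and returns the decoded JSON, and the sample pages and cursor value are made up.

```python
from typing import Callable, Iterator


def iter_items(fetch_page: Callable[[dict], dict], limit: int, order: str) -> Iterator:
    """Yield every item by following next_page until it is null."""
    page = None
    while True:
        # Keep order fixed: a cursor is only valid with the order that created it.
        params = {"limit": limit, "order": order}
        if page is not None:
            params["page"] = page
        response = fetch_page(params)
        yield from response["data"]
        page = response.get("next_page")
        if page is None:  # JSON null decodes to None
            return


# Hypothetical responses keyed by cursor; None is the first page.
FAKE_PAGES = {
    None: {"data": ["a", "b"], "next_page": "cursor-2"},
    "cursor-2": {"data": ["c"], "next_page": None},
}

items = list(iter_items(lambda params: FAKE_PAGES[params.get("page")], limit=2, order="desc"))
print(items)  # ['a', 'b', 'c']
```

The loop passes each cursor back unchanged and never parses it, because cursors are opaque.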

For an example that pages forward and back through `GET /v1/sessions`, see [Listing sessions](https://platform.claude.com/docs/en/managed-agents/session-operations#listing-sessions).

The SDKs provide an auto-paginating iterator that follows `next_page` for you. For example, each of the following walks through every session:

* **Python:** `for session in client.beta.sessions.list()`
* **TypeScript:** `for await (const session of client.beta.sessions.list())`
* **Go:** `client.Beta.Sessions.ListAutoPaging()`
* **Java:** `client.beta().sessions().list().autoPager()`
* **C#:** `(await client.Beta.Sessions.List()).Paginate()`
* **PHP:** `$client->beta->sessions->list()->pagingEachItem()`
* **Ruby:** `client.beta.sessions.list.auto_paging_each`

SDK auto-pagination is forward-only. To go back a page, read `prev_page` from the response and pass it as the `page` parameter yourself. See [SDKs, CLI, and libraries](https://platform.claude.com/docs/en/cli-sdks-libraries/overview) for details.
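
Stepping back one page by hand might look like this minimal sketch. The `previous_page` helper and its `fetch_page` argument (a function that calls `GET /v1/sessions` and returns the decoded JSON) are hypothetical, and the sample pages are made up.

```python
from typing import Callable, Optional


def previous_page(
    fetch_page: Callable[[dict], dict], response: dict, params: dict
) -> Optional[dict]:
    """Hypothetical helper: fetch the page before response, or None on the first page."""
    cursor = response.get("prev_page")
    if cursor is None:
        return None
    # Reuse the original limit and order; only the page cursor changes.
    return fetch_page({**params, "page": cursor})


# Hypothetical responses for two adjacent pages.
first = {"data": ["s1", "s2"], "prev_page": None, "next_page": "cursor-2"}
second = {"data": ["s3"], "prev_page": "cursor-1", "next_page": None}
pages_by_cursor = {"cursor-1": first, "cursor-2": second}


def fake_fetch(params: dict) -> dict:
    return pages_by_cursor[params["page"]]


earlier = previous_page(fake_fetch, second, {"limit": 2, "order": "desc"})
print(earlier["data"])  # ['s1', 's2']
```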

<Note>
  Some list endpoints use a different cursor scheme. The Message Batches API (see [Batch processing](https://platform.claude.com/docs/en/build-with-claude/batch-processing)), the [Models API](https://platform.claude.com/docs/en/api/models/list), and several [Admin API](https://platform.claude.com/docs/en/manage-claude/admin-api) endpoints take `after_id` and `before_id` query parameters instead of `page`. Their responses return `has_more`, `first_id`, and `last_id` instead of `next_page`. Check each endpoint’s reference page for its exact pagination fields.
</Note>
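
For endpoints that use ID cursors, a forward loop can be sketched as follows. It assumes that passing the previous response's `last_id` as `after_id` returns the next page and that `has_more` is false on the final page. The `fetch_page` argument and the sample data are hypothetical.

```python
from typing import Callable, Iterator


def iter_by_id(fetch_page: Callable[[dict], dict], limit: int) -> Iterator[dict]:
    """Yield every item by passing last_id back as after_id (assumed behavior)."""
    params = {"limit": limit}
    while True:
        response = fetch_page(params)
        yield from response["data"]
        if not response["has_more"]:
            return
        params = {"limit": limit, "after_id": response["last_id"]}


# Hypothetical responses keyed by after_id; None is the first page.
FAKE_ID_PAGES = {
    None: {"data": [{"id": "m1"}, {"id": "m2"}], "has_more": True, "first_id": "m1", "last_id": "m2"},
    "m2": {"data": [{"id": "m3"}], "has_more": False, "first_id": "m3", "last_id": "m3"},
}

ids = [item["id"] for item in iter_by_id(lambda p: FAKE_ID_PAGES[p.get("after_id")], limit=2)]
print(ids)  # ['m1', 'm2', 'm3']
```

The stop condition is the main difference from `page` cursors: this loop checks `has_more` rather than waiting for a `null` cursor.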

## Rate limits and availability

### Rate limits

The API enforces rate limits and spend limits to prevent misuse and manage capacity. Limits are organized into usage tiers; your organization is placed on a tier automatically and can move to a higher tier over time. Each tier has:

* **Spend limits:** Maximum monthly cost for API usage
* **Rate limits:** Maximum number of requests per minute (RPM) and tokens per minute (TPM)

To check or raise your limits:

* **View rate limits:** Go to [Rate limits in the Claude Console](https://platform.claude.com/spending/rate-limits).
* **View spend limits:** Go to [Spend limits in the Claude Console](https://platform.claude.com/spending/spend-limits).
* **Request higher limits:** See [Requesting higher limits](https://platform.claude.com/docs/en/api/rate-limits#requesting-higher-limits).

For detailed information about limits, tiers, and the token bucket algorithm used for rate limiting, see [Rate limits](https://platform.claude.com/docs/en/api/rate-limits).
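
The following minimal sketch shows how a generic token bucket behaves: capacity refills continuously instead of resetting at fixed intervals. It illustrates the general algorithm rather than the API's own implementation. The `TokenBucket` class, the 60 RPM limit, and the choice of a burst capacity equal to the per-minute limit are assumptions.

```python
class TokenBucket:
    """Hypothetical client-side limiter; times are in seconds."""

    def __init__(self, per_minute: float, now: float = 0.0) -> None:
        self.capacity = float(per_minute)  # assumption: burst size equals the limit
        self.refill_per_second = per_minute / 60
        self.available = self.capacity
        self.updated = now

    def try_acquire(self, cost: float, now: float) -> bool:
        # Add capacity for the elapsed time, without exceeding the maximum.
        elapsed = now - self.updated
        self.available = min(self.capacity, self.available + elapsed * self.refill_per_second)
        self.updated = now
        if cost > self.available:
            return False
        self.available -= cost
        return True


bucket = TokenBucket(per_minute=60)  # assumed 60 RPM limit
burst = [bucket.try_acquire(1, now=0.0) for _ in range(61)]
print(burst.count(True))  # 60

# One second later, capacity for one more request has refilled.
after_wait = bucket.try_acquire(1, now=1.0)
print(after_wait)  # True
```

To approximate both RPM and TPM, you could keep two buckets: one that charges 1 per request and one that charges each request's token count.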

### Availability

The Claude API is available in [many countries and regions](https://platform.claude.com/docs/en/api/supported-regions). Check that list to confirm availability in your location.

## Next steps

<CardGroup cols={2}>
  <Card title="Messages API reference" icon="book" href="https://platform.claude.com/docs/en/api/messages/create">
    Complete API specification for direct model interactions
  </Card>

  <Card title="Claude Managed Agents reference" icon="brain" href="https://platform.claude.com/docs/en/managed-agents/sessions">
    Agents, Sessions, and Environments endpoints
  </Card>

  <Card title="Client SDKs" icon="code" href="https://platform.claude.com/docs/en/cli-sdks-libraries/overview">
    Python, TypeScript, C#, Go, Java, PHP, Ruby, and Rust (in beta)
  </Card>

  <Card title="Rate limits" icon="gauge" href="https://platform.claude.com/docs/en/api/rate-limits">
    Usage tiers, requesting higher limits, and the token bucket algorithm
  </Card>
</CardGroup>