---
title: Beta headers
url: https://platform.claude.com/docs/en/api/beta-headers
description: Access experimental features before they become part of the standard API with the `anthropic-beta` header or the SDK's `betas` parameter.
---

Beta headers give you access to experimental features and new model capabilities before they become part of the standard API.

<Info>
  The [client SDK](https://platform.claude.com/docs/en/cli-sdks-libraries/overview) exposes a `client.beta` namespace for calling the API with beta features enabled (C# and Go: `client.Beta`; Java and Rust: `client.beta()`; PHP: `$client->beta`).
</Info>

## How to use beta headers

To access beta features, include the `anthropic-beta` header in your API requests:

```http
POST /v1/messages
Authorization: Bearer YOUR_API_KEY
anthropic-version: 2026-10-21
anthropic-beta: BETA_FEATURE_NAME
content-type: application/json
```

Each feature’s documentation states the exact beta name to send. The [API overview](https://platform.claude.com/docs/en/api/overview) lists the APIs in beta.

The following example sends a request with the [context editing](https://platform.claude.com/docs/en/build-with-claude/context-editing) beta. The SDK takes beta names through the `betas` parameter (C# and Go: `Betas`; Java: `.addBeta()`; Rust: `.add_beta()`) and sends the `anthropic-beta` header for you:

<CodeGroup>
  ```bash cURL
  curl https://api.anthropic.com/v1/messages \
    -H "x-api-key: $ANTHROPIC_API_KEY" \
    -H "anthropic-version: 2026-10-21" \
    -H "anthropic-beta: context-management-2025-06-27" \
    -H "content-type: application/json" \
    -d '{
      "model": "claude-opus-5-6",
      "max_tokens": 1024,
      "messages": [
        {"role": "user", "content": "Hello, Claude"}
      ]
    }'
  ```

  ```bash CLI
  ant beta:messages create \
    --beta context-management-2025-06-27 \
    --model claude-opus-5-6 \
    --max-tokens 1024 \
    --message '{role: user, content: "Hello, Claude"}'
  ```

  ```python Python
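  from anthropic import Anthropic

  # Reads the API key from the ANTHROPIC_API_KEY environment variable
  client = Anthropic()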

  response = client.beta.messages.create(
      model="claude-opus-5-6",
      max_tokens=1024,
      messages=[{"role": "user", "content": "Hello, Claude"}],
      betas=["context-management-2025-06-27"],
  )

  print(response.content)
  ```

  ```typescript TypeScript
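  import Anthropic from "@anthropic-ai/sdk";

  // Reads the API key from the ANTHROPIC_API_KEY environment variable
  const client = new Anthropic();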

  const msg = await client.beta.messages.create({
    model: "claude-opus-5-6",
    max_tokens: 1024,
    messages: [{ role: "user", content: "Hello, Claude" }],
    betas: ["context-management-2025-06-27"]
  });

  console.log(msg.content);
  ```

  ```csharp C#
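  // Assumption: these namespaces match your SDK version
  using System;
  using Anthropic;
  using Anthropic.Models.Beta.Messages;
  using Model = Anthropic.Models.Messages.Model;

  var client = new AnthropicClient();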

  var message = await client.Beta.Messages.Create(
      new MessageCreateParams
      {
          Model = Model.ClaudeOpus5_6,
          MaxTokens = 1024,
          Messages = [new BetaUserMessageParam { Content = "Hello, Claude" }],
          Betas = ["context-management-2025-06-27"],
      }
  );

  Console.WriteLine(string.Join("\n", message.Content));
  ```

  ```go Go
  package main

  import (
  	"context"
  	"fmt"

  	"github.com/anthropics/anthropic-sdk-go/v2"
  )

  func main() {
  	// Reads the API key from the ANTHROPIC_API_KEY environment variable
  	client := anthropic.NewClient()

  	message, err := client.Beta.Messages.New(context.TODO(), anthropic.BetaMessageNewParams{
  		Model:     anthropic.ModelClaudeOpus5_6,
  		MaxTokens: 1024,
  		Messages: []anthropic.BetaMessageParam{
  			anthropic.NewBetaUserMessage(anthropic.NewBetaTextBlock("Hello, Claude")),
  		},
  		Betas: []anthropic.AnthropicBeta{anthropic.AnthropicBetaContextManagement2025_06_27},
  	})
  	if err != nil {
  		panic(err)
  	}

  	fmt.Printf("%+v\n", message.Content)
  }
  ```

  ```java Java
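  import com.anthropic.client.AnthropicClient;
  import com.anthropic.client.okhttp.AnthropicOkHttpClient;
  import com.anthropic.models.beta.AnthropicBeta;
  import com.anthropic.models.beta.messages.BetaMessage;
  import com.anthropic.models.beta.messages.MessageCreateParams;
  import com.anthropic.models.messages.Model;

  public class Main {
      public static void main(String[] args) {
          AnthropicClient client = AnthropicOkHttpClient.fromEnv();

          MessageCreateParams params = MessageCreateParams.builder()
              .model(Model.CLAUDE_OPUS_5_6)
              .maxTokens(1024)
              .addUserMessage("Hello, Claude")
              .addBeta(AnthropicBeta.CONTEXT_MANAGEMENT_2025_06_27)
              .build();

          BetaMessage message = client.beta().messages().create(params);
          System.out.println(message.content());
      }
  }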
  ```

  ```php PHP
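  <?php

  require 'vendor/autoload.php';

  // Assumption: these namespaces match your SDK version
  use Anthropic\Client;
  use Anthropic\Messages\Model;

  $client = new Client();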

  $message = $client->beta->messages->create(
      maxTokens: 1024,
      messages: [['role' => 'user', 'content' => 'Hello, Claude']],
      model: Model::CLAUDE_OPUS_5_6,
      betas: ['context-management-2025-06-27'],
  );

  echo $message;
  ```

  ```ruby Ruby
  require "anthropic"

  # Reads the API key from the ANTHROPIC_API_KEY environment variable
  client = Anthropic::Client.new

  message = client.beta.messages.create(
    model: Anthropic::Model::CLAUDE_OPUS_5_6,
    max_tokens: 1024,
    messages: [{role: "user", content: "Hello, Claude"}],
    betas: ["context-management-2025-06-27"]
  )

  puts(message.content)
  ```

  ```rust Rust
  let client = Client::from_env()?;

  let question = BetaMessageParam::user("Hello, Claude");
  let params = MessageCreateParams::builder()
      .model(Model::ClaudeOpus5_6)
      .max_tokens(1024)
      .messages([question])
      .add_beta(AnthropicBeta::ContextManagement2025_06_27)
      .build();
  let response = client.beta().messages().create(params).await?;

  println!("{:#?}", response.content);
  ```
</CodeGroup>
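
If you call the API without an SDK, you set the header yourself. The following minimal sketch mirrors the cURL example using only the Python standard library. It builds the request without sending it, and `build_beta_request` is a hypothetical helper, not part of any SDK.

```python
import json
import os
import urllib.request


def build_beta_request(beta_name: str, api_key: str) -> urllib.request.Request:
    """Hypothetical helper: build (but don't send) a Messages request with one beta."""
    body = {
        "model": "claude-opus-5-6",
        "max_tokens": 1024,
        "messages": [{"role": "user", "content": "Hello, Claude"}],
    }
    return urllib.request.Request(
        "https://api.anthropic.com/v1/messages",
        data=json.dumps(body).encode("utf-8"),
        headers={
            "x-api-key": api_key,
            "anthropic-version": "2026-10-21",
            "anthropic-beta": beta_name,  # The beta name goes in a header, not the body
            "content-type": "application/json",
        },
        method="POST",
    )


# Falls back to a placeholder key when the environment variable isn't set
request = build_beta_request(
    "context-management-2025-06-27",
    os.environ.get("ANTHROPIC_API_KEY", "YOUR_API_KEY"),
)
```

To send the request, pass it to `urllib.request.urlopen(request)`.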

<Warning>
  Beta features are experimental and may:

  * Have breaking changes with notice
  * Be deprecated or removed
  * Have different rate limits or pricing
  * Not be available in all regions
</Warning>

### Multiple beta features

To use multiple beta features in a single request, include all feature names in the header separated by commas:

```http
anthropic-beta: feature1,feature2,feature3
```

You can also send the `anthropic-beta` header more than once in the same request. The Claude API reads every `anthropic-beta` header, so the following is equivalent to the previous example:

```http
anthropic-beta: feature1
anthropic-beta: feature2
anthropic-beta: feature3
```
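
One way to picture the equivalence is to split every `anthropic-beta` value on commas and combine the results. The following sketch models that reading. It is an illustration, not the API's implementation: `parse_betas` is a hypothetical helper.

```python
def parse_betas(headers: list[tuple[str, str]]) -> list[str]:
    """Hypothetical helper: collect beta names from every anthropic-beta header."""
    betas: list[str] = []
    for name, value in headers:
        # HTTP header names are case-insensitive
        if name.lower() == "anthropic-beta":
            betas.extend(value.split(","))
    return betas


comma_separated = [("anthropic-beta", "feature1,feature2,feature3")]
repeated = [
    ("anthropic-beta", "feature1"),
    ("anthropic-beta", "feature2"),
    ("anthropic-beta", "feature3"),
]

print(parse_betas(comma_separated) == parse_betas(repeated))  # True
```

The headers are a list of pairs because a dictionary can't hold the same key twice.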

With the SDK, list each feature:

| Language | Example |
| ----- | ----- |
| Python | `betas=["feature1", "feature2"]` |
| TypeScript, Ruby | `betas: ["feature1", "feature2"]` |
| PHP | `betas: ['feature1', 'feature2']` |
| C# | `Betas = ["feature1", "feature2"]` |
| Go | `Betas: []anthropic.AnthropicBeta{"feature1", "feature2"}` |
| Java | `.addBeta("feature1").addBeta("feature2")` |
| Rust | `.betas(["feature1", "feature2"])` |

With the CLI, pass a single `--beta` flag with the feature names separated by commas (for example, `--beta feature1,feature2`). You can also repeat the flag (for example, `--beta feature1 --beta feature2`).

### Beta features on other platforms

Beta names are the same on every platform that accepts them, but not every platform accepts every beta. These platforms take beta names in the `anthropic-beta` header, as the Claude API does:

* [Claude Platform on AWS](https://platform.claude.com/docs/en/build-with-claude/claude-platform-on-aws)
* [Claude Models on Google Cloud (Anthropic managed)](https://platform.claude.com/docs/en/build-with-claude/claude-models-on-google-cloud/anthropic-managed)
* [Claude Models on Google Cloud (Google managed)](https://platform.claude.com/docs/en/build-with-claude/claude-models-on-google-cloud/google-managed)
* [Claude in Microsoft Foundry](https://platform.claude.com/docs/en/build-with-claude/claude-in-microsoft-foundry)

To send several betas on these platforms, put their names in one header, separated by commas. Claude Models on Google Cloud (Google managed) reads only one `anthropic-beta` header and ignores the rest, so betas in the other headers don’t take effect.
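
If different parts of your code each add an `anthropic-beta` header, you can merge them before sending. The following is a minimal sketch, assuming your headers are a list of name and value pairs. `collapse_beta_headers` is a hypothetical helper, and dropping duplicate names is a choice made for this example.

```python
def collapse_beta_headers(headers: list[tuple[str, str]]) -> list[tuple[str, str]]:
    """Hypothetical helper: merge all anthropic-beta headers into a single one."""
    merged: list[tuple[str, str]] = []
    betas: list[str] = []
    for name, value in headers:
        if name.lower() != "anthropic-beta":
            merged.append((name, value))  # Keep other headers unchanged
            continue
        for beta in value.split(","):
            beta = beta.strip()
            # Skip empty entries and duplicates, keeping first-seen order
            if beta and beta not in betas:
                betas.append(beta)
    if betas:
        merged.append(("anthropic-beta", ",".join(betas)))
    return merged


headers = collapse_beta_headers([
    ("anthropic-beta", "feature1"),
    ("content-type", "application/json"),
    ("anthropic-beta", "feature2,feature3"),
])
print(headers)
# [('content-type', 'application/json'), ('anthropic-beta', 'feature1,feature2,feature3')]
```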

On Amazon Bedrock, the place you put beta names depends on the API you call:

* [Claude in Amazon Bedrock](https://platform.claude.com/docs/en/build-with-claude/claude-in-amazon-bedrock) (`bedrock-mantle` endpoints) takes them in the `anthropic-beta` header.
* The [InvokeModel API](https://platform.claude.com/docs/en/build-with-claude/claude-on-amazon-bedrock-legacy) reads them from the request body, not from a header. List them in the body’s `anthropic_beta` array, one name per element (for example, `"anthropic_beta": ["feature1", "feature2"]`).
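
The two Bedrock cases can be sketched as follows. `place_betas` and the labels `"bedrock-mantle"` and `"invoke-model"` are hypothetical names for this example. The headers and body are partial: authentication and any other fields each API requires are left out.

```python
def place_betas(api: str, headers: dict, body: dict, betas: list[str]) -> tuple[dict, dict]:
    """Hypothetical helper: return copies of headers and body with betas added."""
    headers, body = dict(headers), dict(body)  # Don't modify the caller's dicts
    if api == "bedrock-mantle":
        # Header form: one comma-separated value
        headers["anthropic-beta"] = ",".join(betas)
    elif api == "invoke-model":
        # Body form: one array element per beta name
        body["anthropic_beta"] = list(betas)
    else:
        raise ValueError(f"unknown API label: {api}")
    return headers, body


# Partial request body for illustration only
base_body = {"max_tokens": 1024}
names = ["feature1", "feature2"]

mantle_headers, mantle_body = place_betas("bedrock-mantle", {}, base_body, names)
invoke_headers, invoke_body = place_betas("invoke-model", {}, base_body, names)

print(mantle_headers)  # {'anthropic-beta': 'feature1,feature2'}
print(invoke_body)  # {'max_tokens': 1024, 'anthropic_beta': ['feature1', 'feature2']}
```

The header name uses a hyphen (`anthropic-beta`), while the body field uses an underscore (`anthropic_beta`).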

### Endpoint-specific headers

Some beta APIs are scoped to specific endpoints and require a feature-specific beta header on every request:

| Endpoints | Beta header |
| ----- | ----- |
| `/v1/agents`, `/v1/sessions`, `/v1/environments` | `managed-agents-2026-04-01` |
| `/v1/tunnels` | `mcp-tunnels-2026-06-22` |
| `/v1/memory_stores` and sub-resources | `agent-memory-2026-07-22` |

The SDK’s `client.beta` namespace (C# and Go: `client.Beta`; Java and Rust: `client.beta()`; PHP: `$client->beta`) adds these headers automatically. Add them yourself only when making raw HTTP requests. See the [Claude Managed Agents overview](https://platform.claude.com/docs/en/managed-agents/overview), [Using agent memory](https://platform.claude.com/docs/en/managed-agents/memory), and the [MCP tunnels reference](https://platform.claude.com/docs/en/agents-and-tools/mcp-tunnels/reference#tunnels-api) for details.

You can’t always combine endpoint-specific headers on the same endpoint. On memory store endpoints, `agent-memory-2026-07-22` replaces `managed-agents-2026-04-01`: sending both on the same request returns a `400` error. The SDK sends the correct header for each endpoint automatically.

On [Claude Managed Agents for Amazon Bedrock](https://platform.claude.com/docs/en/managed-agents/amazon-bedrock), memory store endpoints take `managed-agents-2026-04-01` instead of `agent-memory-2026-07-22`.
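
For raw HTTP requests, these rules can be sketched as a lookup from request path to beta header. `endpoint_beta` and its `on_bedrock` parameter are hypothetical, and this is not the SDK's logic. The table mentions sub-resources only for `/v1/memory_stores`, so applying the same prefix match to the other endpoints is an assumption.

```python
from typing import Optional

MANAGED_AGENTS = "managed-agents-2026-04-01"
MCP_TUNNELS = "mcp-tunnels-2026-06-22"
AGENT_MEMORY = "agent-memory-2026-07-22"


def endpoint_beta(path: str, on_bedrock: bool = False) -> Optional[str]:
    """Hypothetical helper: pick the endpoint-specific beta header for a path."""

    def under(prefix: str) -> bool:
        # Match the endpoint itself or any path below it
        return path == prefix or path.startswith(prefix + "/")

    if under("/v1/memory_stores"):
        # Return exactly one header; sending both returns a 400 error
        return MANAGED_AGENTS if on_bedrock else AGENT_MEMORY
    # Assumption: sub-resources of these endpoints use the same header
    if any(under(p) for p in ("/v1/agents", "/v1/sessions", "/v1/environments")):
        return MANAGED_AGENTS
    if under("/v1/tunnels"):
        return MCP_TUNNELS
    return None  # The path isn't in the table


print(endpoint_beta("/v1/memory_stores"))  # agent-memory-2026-07-22
print(endpoint_beta("/v1/memory_stores", on_bedrock=True))  # managed-agents-2026-04-01
```

Returning a single value per path keeps the two memory store headers from ending up on the same request.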

### Version naming conventions

Beta feature names typically follow the pattern `feature-name-YYYY-MM-DD`, where the date indicates when the beta was released. Always use the exact beta feature name as documented.
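
The following sketch splits a name into its feature and date parts, for example to log how old a beta is. `parse_beta_name` is a hypothetical helper. Because the pattern is typical rather than guaranteed, it returns `None` for names that don't match instead of rejecting them.

```python
import re
from datetime import date
from typing import Optional

# Feature name, a hyphen, then a trailing YYYY-MM-DD date
BETA_PATTERN = re.compile(r"(?P<feature>.+)-(?P<date>\d{4}-\d{2}-\d{2})")


def parse_beta_name(beta: str) -> Optional[tuple[str, date]]:
    """Hypothetical helper: return (feature, release date), or None if no match."""
    match = BETA_PATTERN.fullmatch(beta)
    if match is None:
        return None
    try:
        return match["feature"], date.fromisoformat(match["date"])
    except ValueError:
        return None  # The digits have the right shape but aren't a real date


print(parse_beta_name("context-management-2025-06-27"))
# ('context-management', datetime.date(2025, 6, 27))
```

Treat the parsed parts as informational, and send the original string unchanged.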

## Error handling

If you use an invalid beta name, or a beta your organization doesn’t have access to, you’ll receive a `400` error response:

```json Output
{
  "type": "error",
  "error": {
    "type": "invalid_request_error",
    "message": "Unexpected value(s) `invalid-beta-name` for the `anthropic-beta` header. Please consult our documentation at platform.claude.com/docs or try again without the header."
  },
  "request_id": "req_011CcnGfC9fELffo2EALu4Wd"
}
```
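
To tell this error apart from other `400` responses, you can inspect the error type and message. The following is a minimal sketch, and `is_beta_header_error` is a hypothetical helper. Checking the message for `anthropic-beta` is an assumption based on the sample response, and the wording could change.

```python
import json


def is_beta_header_error(status: int, raw_body: str) -> bool:
    """Hypothetical helper: guess whether a response rejects the beta header."""
    if status != 400:
        return False
    error = json.loads(raw_body).get("error", {})
    # Assumption: the message mentions the header name, as in the sample response
    return (
        error.get("type") == "invalid_request_error"
        and "anthropic-beta" in error.get("message", "")
    )


# Shortened version of the sample error response
sample = json.dumps({
    "type": "error",
    "error": {
        "type": "invalid_request_error",
        "message": "Unexpected value(s) `invalid-beta-name` for the `anthropic-beta` header.",
    },
})

print(is_beta_header_error(400, sample))  # True
```

The same response covers an invalid name and a beta your organization can't access, so check both the spelling and your access before retrying.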

## Getting help

For updates to beta features, see the [release notes](https://platform.claude.com/docs/en/release-notes/overview). For help with production issues, contact [support](https://support.claude.com/).

## Next steps

<CardGroup cols={2}>
  <Card title="Errors" icon="info" href="https://platform.claude.com/docs/en/api/errors">
    Understand the HTTP status codes, error response shape, and request IDs the Claude API returns, and handle errors with the SDK’s typed exceptions.
  </Card>

  <Card title="API overview" icon="compass" href="https://platform.claude.com/docs/en/api/overview">
    Explore the Claude API’s features, including the APIs in beta.
  </Card>
</CardGroup>