---
title: Claude API errors
url: https://platform.claude.com/docs/en/api/errors
description: Understand the HTTP status codes, error response shape, and request IDs the Claude API returns, and handle errors with the SDK's typed exceptions.
---

To find which SDK error an API error maps to, see [SDK error types](https://platform.claude.com/docs/en/api/errors#sdk-error-types). To catch it in your code, see [Handle errors](https://platform.claude.com/docs/en/api/handle-errors). For TLS failures, see [TLS handshake errors](https://platform.claude.com/docs/en/api/errors#tls-handshake-errors).

## HTTP errors

The API reports errors with the following HTTP status codes and error types:

* 400 - `invalid_request_error`: There’s an issue with the format or content of your request. The API might also use this error type for other 4xx status codes not listed in this section. The API also returns a 400 when usage reaches an organization or workspace [spend limit you set](https://platform.claude.com/docs/en/api/rate-limits#setting-your-own-spend-limit). Limits on the [Claude Code workspace](https://platform.claude.com/docs/en/manage-claude/workspaces#claude-code-workspace) are the exception: they can return a 429 instead. If the message names a problem with your request, look for it in [Common validation errors](https://platform.claude.com/docs/en/api/errors#common-validation-errors).

* 401 - `authentication_error`: There’s an issue with your credential (for example, an API key that’s malformed, revoked, or expired; see [Key expiration](https://platform.claude.com/docs/en/manage-claude/api-keys#key-expiration)). On Claude Platform on AWS, this can also indicate a problem with your AWS credentials or SigV4 signature. For the credentials you can send, see [Authentication](https://platform.claude.com/docs/en/manage-claude/authentication). To create a key, see [Get your Claude API key](https://platform.claude.com/docs/en/get-api-key).

  On Claude Models on Google Cloud (Anthropic managed), a 401 can mean a problem with your [Google Cloud credentials](https://platform.claude.com/docs/en/build-with-claude/claude-models-on-google-cloud/anthropic-managed#authentication).

  A 401 whose message begins `CORS requests are not allowed for this Organization` is not a problem with your credential. The request includes an `Origin` header, which browsers add, and a setting on your organization or workspace blocks requests sent directly from a browser. The message continues `because of custom retention settings` or `because of its settings`. The first ending appears only for data retention arrangements, such as zero data retention (ZDR). The second appears for every other setting that blocks browser requests. No change to the browser request fixes it, so send the request from your own back end; see [Browser-based applications](https://platform.claude.com/docs/en/manage-claude/authentication#browser-based-applications).

* 402 - `billing_error`: There’s an issue with your billing or payment information. Check your payment details in the [Claude Console](https://platform.claude.com), or in AWS Marketplace if you’re using Claude Platform on AWS.

* 403 - `permission_error`: Your API key does not have permission to use the specified resource. Check your organization’s access and workspace settings in the [Claude Console](https://platform.claude.com).

  In Claude Code and the Claude Agent SDK, continuing a conversation from another organization can cause a 403. For the fix, see [A 403 error for a conversation from another organization](https://platform.claude.com/docs/en/build-with-claude/preserved-thinking#another-organization-403).

  On Claude Models on Google Cloud (Anthropic managed), Google Cloud checks each request before forwarding it to Anthropic. To fix a 403, do the following:

  * Check that `claude.googleapis.com` is enabled on your project.
  * Check that the caller’s [IAM role](https://platform.claude.com/docs/en/build-with-claude/claude-models-on-google-cloud/anthropic-managed#iam-roles) allows the request.
  * If the 403 says `Permission 'UNKNOWN' denied`, check the request’s path. Google Cloud doesn’t offer that route, so no IAM role fixes it.

* 404 - `not_found_error`: The requested resource was not found. Check the endpoint path and any resource IDs in the request URL.

* 409 - `conflict_error`: The request conflicts with the current state of a resource. For example, the resource was modified concurrently, or a value that must be unique is already in use. Resolve the conflict, then retry the request.

* 413 - `request_too_large`: The request exceeds the maximum allowed number of bytes. See [Request size limits](https://platform.claude.com/docs/en/api/errors#request-size-limits) for per-endpoint maximums.

* 429 - `rate_limit_error`: Your organization has hit a [rate limit](https://platform.claude.com/docs/en/api/rate-limits), reached its usage tier’s monthly spend cap, or reached a spend limit on the Claude Code workspace. A tier spend-cap 429 has no `retry-after` header and keeps failing until access resumes; see [Reaching your spend cap](https://platform.claude.com/docs/en/api/rate-limits#reaching-your-spend-cap) for how to recognize it. A sharp increase in usage can also cause a 429 even while you’re under your rate limits; see [Ramp limits](https://platform.claude.com/docs/en/api/rate-limits#ramp-limits).

  To tell the spend cap from a rate limit in code, check the [error code](https://platform.claude.com/docs/en/api/errors#error-codes).

  A 429 can also have the error code `schema_compilation_rate_limit_exceeded`. It means that your organization used up its share of the time to compile JSON output schemas. Retry later, or send fewer different schemas. See [Schema compilation](https://platform.claude.com/docs/en/build-with-claude/structured-outputs/schema-rules#schema-compilation) in Structured outputs schema rules.

* 500 - `api_error`: An unexpected error occurred inside Anthropic’s systems. Don’t retry if the response’s `x-should-retry` header is `false` (see [Retries](https://platform.claude.com/docs/en/api/errors#retries)). If the error persists, contact support with the [request ID](https://platform.claude.com/docs/en/api/errors#request-id). If the error type is `timeout_error` instead, see the 504 entry.

* 504 - `timeout_error`: The request timed out while processing. The API also returns `timeout_error` with other status codes, such as a 500 when a request reaches the server’s time limit before the response starts. For long-running Messages API requests, use the [streaming Messages API](https://platform.claude.com/docs/en/build-with-claude/streaming). See [Long requests](https://platform.claude.com/docs/en/api/errors#long-requests) for more options.

* 529 - `overloaded_error`: The API is temporarily overloaded.

  <Warning>
    A 529 error can occur when the API experiences high traffic across all users.
  </Warning>

  A 529 can also mean that the API can’t compile your JSON output schema right now. Retry later. See [Schema compilation](https://platform.claude.com/docs/en/build-with-claude/structured-outputs/schema-rules#schema-compilation) in Structured outputs schema rules.
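
One way to use this list is as a first-pass triage by status code. The following is a minimal sketch: the `triage` function and the action names are hypothetical, and the fallbacks for unlisted statuses are assumptions.

```python
# Hypothetical action names: these are illustrative, not part of the API.
ACTIONS = {
    400: "fix_request",
    401: "fix_credentials",
    402: "fix_billing",
    403: "fix_permissions",
    404: "fix_request",
    408: "retry_later",  # Not in the list, but the SDK retries it by default.
    409: "resolve_conflict",
    413: "shrink_request",
    429: "check_error_code",
}


def triage(status: int) -> str:
    """Return a first-pass action for an HTTP error status."""
    if status in ACTIONS:
        return ACTIONS[status]
    if status >= 500:
        # Covers 500, 504, 529, and (by assumption) any other 5xx.
        return "retry_later"
    if status >= 400:
        # Assumption: treat an unlisted 4xx as a problem with the request.
        return "fix_request"
    raise ValueError(f"{status} is not an error status")
```

The status alone isn’t always enough. A 400 can mean a spend limit, a 401 can mean a blocked browser request, and a 500 with `x-should-retry: false` shouldn’t be retried.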

When you receive a [streaming](https://platform.claude.com/docs/en/build-with-claude/streaming) response over server-sent events (SSE), an error can occur after the API returns a 200 response. In that case, the error arrives as an event in the stream, not as an HTTP error status. See [Error events](https://platform.claude.com/docs/en/build-with-claude/streaming#error-events) for the shape of mid-stream errors.

The SDK doesn’t retry an error in a stream. To catch one, see [Handle an error in a stream](https://platform.claude.com/docs/en/api/handle-errors#handle-an-error-in-a-stream).
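
If you read the stream without the SDK, you need to detect these failures yourself. This minimal sketch assumes that each event’s JSON fits on one `data:` line and that an error event has the same shape as an error response body. `StreamFailed` and `read_events` are hypothetical names.

```python
import json
from collections.abc import Iterable


class StreamFailed(Exception):
    """Hypothetical exception for a stream that fails after the 200 response."""


def read_events(lines: Iterable[str]) -> list[dict]:
    """Collect SSE payloads, raising on an error event or a cut-off stream."""
    events = []
    for line in lines:
        # Skip "event:" lines, comments, and blank separators.
        if not line.startswith("data:"):
            continue
        # Assumption: one JSON object per "data:" line.
        event = json.loads(line[len("data:"):])
        if event.get("type") == "error":
            # Assumption: the payload nests the error type under "error".
            raise StreamFailed(event["error"]["type"])
        events.append(event)
    # A stream that ends without message_stop was cut off early.
    if not any(event.get("type") == "message_stop" for event in events):
        raise StreamFailed("stream ended before message_stop")
    return events
```

The final check matters because a dropped connection can end the stream without any error event.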

### Retries

By default, the SDK retries a failed request up to two times (three attempts in all). To change the number of retries, set `max_retries` (typescript, php: `maxRetries`; java: `.maxRetries()`; csharp: `MaxRetries`; go: `option.WithMaxRetries()`; rust: `.max_retries()`) on the client. A value of `0` turns retries off.

For each failed attempt, the SDK determines two things:

* **Whether the SDK retries:** If the response has an `x-should-retry` header (`true` or `false`), the SDK follows it. Otherwise, the SDK retries connection errors, timeouts, and the statuses 408, 409, 429, and 500 and above.
* **How long the SDK waits:** If the response has a `retry-after` header, the SDK waits as long as the header says. Otherwise, it uses exponential backoff from 0.5 to 8 seconds.

The Go SDK retries some create methods in fewer cases. See [Retries for create methods in the Go SDK](https://platform.claude.com/docs/en/cli-sdks-libraries/sdks/go#retries-for-create-methods).

Without the SDK, follow `x-should-retry` and `retry-after` in your own code and use backoff and a retry limit.
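
The following is a minimal sketch of such a loop, not the SDK’s implementation. It assumes that header names are lowercase, that `retry-after` is a number of seconds, and that the backoff doubles on each attempt. `Response`, `send`, and the helper functions are hypothetical names.

```python
import time
from collections.abc import Callable, Mapping
from typing import NamedTuple


class Response(NamedTuple):
    """Hypothetical stand-in for your HTTP client's response."""

    status: int
    headers: Mapping[str, str]  # Assumption: keys are lowercase.


def should_retry(response: Response) -> bool:
    # The x-should-retry header overrides the status-based rule.
    header = response.headers.get("x-should-retry")
    if header in ("true", "false"):
        return header == "true"
    return response.status in (408, 409, 429) or response.status >= 500


def wait_seconds(response: Response, attempt: int) -> float:
    try:
        # Assumption: retry-after holds a number of seconds.
        return max(0.0, float(response.headers["retry-after"]))
    except (KeyError, ValueError):
        # Assumption: the delay doubles from 0.5 seconds and caps at 8.
        return min(0.5 * 2**attempt, 8.0)


def send_with_retries(
    send: Callable[[], Response],
    max_retries: int = 2,
    sleep: Callable[[float], None] = time.sleep,
) -> Response:
    """Call send() until it succeeds, isn't retryable, or runs out of retries."""
    attempt = 0
    while True:
        response = send()
        if response.status < 400 or attempt >= max_retries or not should_retry(response):
            return response
        sleep(wait_seconds(response, attempt))
        attempt += 1
```

The sketch handles only HTTP responses. A production version would also catch your HTTP client’s connection and timeout exceptions, and might add random jitter so that many clients don’t retry at the same moment.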

## Request size limits

The first-party Claude API enforces these request size limits. For other platforms, see the [API overview](https://platform.claude.com/docs/en/api/overview#request-size-limits).

| Endpoint type | Maximum request size |
| ----- | ----- |
| Messages API | 128 MB |
| Token Counting API | 128 MB |
| [Batch API](https://platform.claude.com/docs/en/build-with-claude/batch-processing) | 256 MB |
| [Files API](https://platform.claude.com/docs/en/build-with-claude/files) | 500 MB |

A request that exceeds its limit fails with a 413 `request_too_large` error. On the first-party Claude API, Cloudflare returns this error before the request reaches the API servers.
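
To avoid uploading a body that will be rejected, you can measure it first. This sketch assumes that 1 MB means 1,000,000 bytes (the stricter reading) and that the limit applies to the encoded body. The endpoint keys and function names are hypothetical.

```python
import json

MB = 1_000_000  # Assumption: decimal megabytes, the stricter reading.

# Hypothetical keys for the rows of the size-limit table.
LIMITS = {
    "messages": 128 * MB,
    "token_counting": 128 * MB,
    "batch": 256 * MB,
    "files": 500 * MB,
}


def fits_limit(size_bytes: int, endpoint: str) -> bool:
    """Return True if a body of this size is within the endpoint's limit."""
    return size_bytes <= LIMITS[endpoint]


def encode_json_body(payload: dict, endpoint: str) -> bytes:
    """Encode a JSON body, raising before the upload if it's too large."""
    # Measure encoded bytes, because the limit is in bytes, not characters.
    body = json.dumps(payload).encode("utf-8")
    if not fits_limit(len(body), endpoint):
        raise ValueError(f"{len(body)} bytes exceeds the {endpoint} limit")
    return body
```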

## Error shapes

The API always returns errors as JSON, with a top-level `error` object that includes a `type` and a `message`. The response also includes a `request_id` field for tracking and debugging. For example:

```json JSON
{
  "type": "error",
  "error": {
    "type": "not_found_error",
    "message": "The requested resource could not be found."
  },
  "request_id": "req_011CSHoEeqs5C35K2UUqR7Fy"
}
```

Under the [API versioning policy](https://platform.claude.com/docs/en/api/versioning), the values within these objects can expand, and new `type` values can appear.
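
A parser can therefore read only the fields it needs and keep `type` as a plain string rather than a closed set. In this minimal sketch, `ParsedError` and `parse_error` are hypothetical names, and the fallback assumes that a proxy between you and the API might return a body in a different format.

```python
import json
from dataclasses import dataclass
from typing import Optional


@dataclass(frozen=True)
class ParsedError:
    """Hypothetical container for the fields of an error body."""

    error_type: Optional[str]  # A plain string, so new types don't break parsing.
    message: str
    request_id: Optional[str]


def parse_error(body: str) -> ParsedError:
    try:
        payload = json.loads(body)
        error = payload["error"]
        # Extra fields in either object are ignored.
        return ParsedError(error["type"], error["message"], payload.get("request_id"))
    except (ValueError, KeyError, TypeError):
        # Assumption: an intermediary might send non-JSON or another shape.
        return ParsedError(None, body, None)
```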

### Error codes

Some errors also have an error code in `error.details.error_code`. One `type` can cover several causes, and a code names one of them.

For example, hitting a rate limit and reaching your [monthly spend cap](https://platform.claude.com/docs/en/api/rate-limits#reaching-your-spend-cap) both cause a 429 `rate_limit_error`. On the Messages API, the spend-cap response adds a code:

```json JSON
{
  "type": "error",
  "error": {
    "type": "rate_limit_error",
    "message": "You have reached your API usage limits: ...",
    "details": { "error_code": "enforced_spend_limit_reached" }
  },
  "request_id": "req_018EeWyXxfu5pfWkrYcMdjWG"
}
```

Other APIs that return this 429, such as Claude Managed Agents, don’t add the code. There, only the `message` tells the two causes apart, and you shouldn’t match it in code. A spend-cap 429 keeps failing until access resumes, so limit your retries after a 429.

The set of codes can grow. If an error has no code or has a code that you don’t recognize, handle it by its `type` or HTTP status.
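
For a 429, that rule might look like the following sketch. The two codes come from this page, while `handle_429` and the strings it returns are hypothetical.

```python
def handle_429(body: dict) -> str:
    """Pick a hypothetical next step for a parsed 429 response body."""
    # "details" is optional, so fall back to an empty dict.
    details = body["error"].get("details") or {}
    code = details.get("error_code")

    if code == "enforced_spend_limit_reached":
        # Keeps failing until access resumes, so retrying doesn't help.
        return "stop"
    if code == "schema_compilation_rate_limit_exceeded":
        # Retry later, or send fewer different schemas.
        return "retry_later"
    # No code or an unknown code: this might still be a spend cap,
    # so retry only a limited number of times.
    return "retry_with_limit"
```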

For the full list of codes, see [`ErrorDetails`](https://platform.claude.com/docs/en/api/$shared#error_details) in the API reference. To find the codes that a method can return, see [Handle a specific error code](https://platform.claude.com/docs/en/api/handle-errors#handle-a-specific-error-code).

## SDK error types

This section lists what to catch or check in the SDK for each kind of error. To write a handler, see [Handle errors](https://platform.claude.com/docs/en/api/handle-errors).

<Tabs>
  <Tab title="Python">
    These classes are in the `anthropic` package unless a row names another. A class also catches its subclasses, so put the narrower class first. For example, `RateLimitError` also catches `EnforcedSpendLimitReachedError`.

    | To handle | Catch |
    | ----- | ----- |
    | One [error code](https://platform.claude.com/docs/en/api/errors#error-codes) | Its own class, such as `anthropic.EnforcedSpendLimitReachedError` (see [Handle a specific error code](https://platform.claude.com/docs/en/api/handle-errors#handle-a-specific-error-code)) |
    | 400 | `BadRequestError` |
    | 401 | `AuthenticationError` |
    | 403 | `PermissionDeniedError` |
    | 404 | `NotFoundError` |
    | 409 | `ConflictError` |
    | 413 | `ContentTooLargeError` |
    | 422 | `UnprocessableEntityError` |
    | 429 | `RateLimitError` |
    | 504 | `GatewayTimeoutError` |
    | 529 | `OverloadedError` |
    | Every 5xx, such as 500, 504, and 529 | `InternalServerError` |
    | Every error response | `APIStatusError` |
    | An error event in a stream | `APIStatusError` |
    | A client timeout (the SDK stopped waiting) | `APITimeoutError` |
    | Every connection failure before a response arrives (including a client timeout) | `APIConnectionError` |
    | A connection that drops or stalls in mid-stream | `httpx2.TransportError` (`httpx2` is the SDK’s HTTP library) |
    | Every error in this table except a dropped stream | `APIError` |

    For a status that has no row, such as 402, catch `APIStatusError` and compare its `status_code`.

    To reach the underlying exception or the raw response, see [Handling errors in Python](https://platform.claude.com/docs/en/cli-sdks-libraries/sdks/python#handling-errors).
  </Tab>

  <Tab title="TypeScript">
    These classes are properties of `Anthropic` unless a row says otherwise. A class also catches its subclasses, so put the narrower class first. For example, `RateLimitError` also catches `EnforcedSpendLimitReachedError`.

    | To handle | Catch |
    | ----- | ----- |
    | One [error code](https://platform.claude.com/docs/en/api/errors#error-codes) | Its own class, such as `Anthropic.EnforcedSpendLimitReachedError` (see [Handle a specific error code](https://platform.claude.com/docs/en/api/handle-errors#handle-a-specific-error-code)) |
    | 400 | `BadRequestError` |
    | 401 | `AuthenticationError` |
    | 403 | `PermissionDeniedError` |
    | 404 | `NotFoundError` |
    | 409 | `ConflictError` |
    | 413 | `ContentTooLargeError` |
    | 422 | `UnprocessableEntityError` |
    | 429 | `RateLimitError` |
    | 504 | `GatewayTimeoutError` |
    | 529 | `OverloadedError` |
    | Every 5xx, such as 500, 504, and 529 | `InternalServerError` |
    | A client timeout (the SDK stopped waiting) | `APIConnectionTimeoutError` |
    | Every connection failure before a response arrives (including a client timeout) | `APIConnectionError` |
    | A connection that drops in mid-stream | `AnthropicError` from `client.messages.stream()`. With `stream: true`, catch the runtime’s own error, such as `TypeError`. |
    | An error event in a stream | `APIError` |
    | Every error in this table except a dropped stream | `APIError` |

    For a status that has no row, such as 402, catch `APIError` and compare its `status`.

    To read the response headers, see [Handling errors in TypeScript](https://platform.claude.com/docs/en/cli-sdks-libraries/sdks/typescript#handling-errors).
  </Tab>

  <Tab title="C#">
    These classes are in the `Anthropic.Exceptions` namespace unless a row names another. A class also catches its subclasses, so put the narrower class first. For example, `AnthropicRateLimitException` also catches `AnthropicEnforcedSpendLimitReachedException`.

    | To handle | Catch |
    | ----- | ----- |
    | One [error code](https://platform.claude.com/docs/en/api/errors#error-codes) | Its own class, such as `Anthropic.Models.AnthropicEnforcedSpendLimitReachedException` (see [Handle a specific error code](https://platform.claude.com/docs/en/api/handle-errors#handle-a-specific-error-code)) |
    | 400 | `AnthropicBadRequestException` |
    | 401 | `AnthropicUnauthorizedException` |
    | 403 | `AnthropicForbiddenException` |
    | 404 | `AnthropicNotFoundException` |
    | 409 | `AnthropicConflictException` |
    | 413 | `AnthropicContentTooLargeException` |
    | 422 | `AnthropicUnprocessableEntityException` |
    | 429 | `AnthropicRateLimitException` |
    | 504 | `AnthropicGatewayTimeoutException` |
    | 529 | `AnthropicOverloadedException` |
    | Every 4xx | `Anthropic4xxException` |
    | Every 5xx, such as 500, 504, and 529 | `Anthropic5xxException` |
    | Every error response | `AnthropicApiException` |
    | An error event in a stream | `AnthropicSseException` |
    | Every error response and every error event in a stream | `AnthropicServiceException` |
    | A connection failure before a response arrives | `AnthropicIOException` |
    | A connection that drops in mid-stream | .NET’s own `IOException` in `System.IO` |
    | A client timeout (the SDK stopped waiting) | .NET’s own `TaskCanceledException` in `System.Threading.Tasks` |
    | Every error in this table except a client timeout and a dropped stream | `AnthropicException` |

    For a status that has no row of its own, such as 402, catch `Anthropic4xxException` and compare its `StatusCode`.
  </Tab>

  <Tab title="Go">
    The Go SDK has one error type, `*anthropic.Error`. You compare its fields instead of catching a class. In this table, `apierr` is a `*anthropic.Error` variable that `errors.As()` fills.

    | To handle | Check |
    | ----- | ----- |
    | One [error code](https://platform.claude.com/docs/en/api/errors#error-codes) | `apierr.ErrorCode() == anthropic.ErrorCodeEnforcedSpendLimitReached` |
    | One HTTP status | `apierr.StatusCode == http.StatusTooManyRequests` |
    | Every error response | `errors.As(err, &apierr)` |
    | An error event in a stream | `errors.As(stream.Err(), &apierr)` |
    | A connection failure, a client timeout, or a connection that drops in mid-stream | Any other `err` that isn’t `nil` |

    Each error code has its own constant (see [Handle a specific error code](https://platform.claude.com/docs/en/api/handle-errors#handle-a-specific-error-code)).

    To print the raw request and response of a `*anthropic.Error`, see [Error handling in Go](https://platform.claude.com/docs/en/cli-sdks-libraries/sdks/go#error-handling).
  </Tab>

  <Tab title="Java">
    These classes are in the `com.anthropic.errors` package unless a row names another. A class also catches its subclasses, so put the narrower class first. For example, `RateLimitException` also catches `EnforcedSpendLimitReachedException`.

    | To handle | Catch |
    | ----- | ----- |
    | One [error code](https://platform.claude.com/docs/en/api/errors#error-codes) | Its own class, such as `com.anthropic.models.EnforcedSpendLimitReachedException` (see [Handle a specific error code](https://platform.claude.com/docs/en/api/handle-errors#handle-a-specific-error-code)) |
    | 400 | `BadRequestException` |
    | 401 | `UnauthorizedException` |
    | 403 | `PermissionDeniedException` |
    | 404 | `NotFoundException` |
    | 409 | `ConflictException` |
    | 413 | `ContentTooLargeException` |
    | 422 | `UnprocessableEntityException` |
    | 429 | `RateLimitException` |
    | 504 | `GatewayTimeoutException` |
    | 529 | `OverloadedException` |
    | Every 5xx, such as 500, 504, and 529 | `InternalServerException` |
    | An error event in a stream | `SseException` |
    | Every error response and every error event in a stream | `AnthropicServiceException` |
    | A connection failure, a client timeout, or a connection that drops in mid-stream | `AnthropicIoException` |
    | Every error in this table | `AnthropicException` |

    For a status that has no row, such as 402, catch `AnthropicServiceException` and compare its `statusCode()`.

    The error’s `errorCode()` and `type()` each return an `Optional`.

    To read the response headers, see [Error handling in Java](https://platform.claude.com/docs/en/cli-sdks-libraries/sdks/java#error-handling).
  </Tab>

  <Tab title="PHP">
    These classes are in the `Anthropic\Core\Exceptions` namespace unless a row names another. A class also catches its subclasses, so put the narrower class first. For example, `RateLimitException` also catches `EnforcedSpendLimitReachedException`.

    | To handle | Catch |
    | ----- | ----- |
    | One [error code](https://platform.claude.com/docs/en/api/errors#error-codes) | Its own class, such as `Anthropic\EnforcedSpendLimitReachedException` (see [Handle a specific error code](https://platform.claude.com/docs/en/api/handle-errors#handle-a-specific-error-code)) |
    | 400 | `BadRequestException` |
    | 401 | `AuthenticationException` |
    | 403 | `PermissionDeniedException` |
    | 404 | `NotFoundException` |
    | 409 | `ConflictException` |
    | 413 | `ContentTooLargeException` |
    | 422 | `UnprocessableEntityException` |
    | 429 | `RateLimitException` |
    | 504 | `GatewayTimeoutException` |
    | 529 | `OverloadedException` |
    | Every 5xx, such as 500, 504, and 529 | `InternalServerException` |
    | Every error response | `APIStatusException` |
    | An error event in a stream | `APIStatusException` |
    | A connection failure before a response arrives or a client timeout | `APIConnectionException` |
    | A connection that drops in mid-stream | The HTTP client’s own exception or none (see the paragraph after this table). With Guzzle 7, a connection reset raises PHP’s `\RuntimeException`. |
    | Every error in this table except a dropped stream | `APIException` |

    If the server closes the connection in mid-stream, the stream ends with no error. Check that a `message_stop` event arrived.

    For a status that has no row, such as 402, catch `APIStatusException` and compare its `status`.

    To reach the underlying exception, see [Error handling in PHP](https://platform.claude.com/docs/en/cli-sdks-libraries/sdks/php#error-handling).
  </Tab>

  <Tab title="Ruby">
    These classes are in the `Anthropic::Errors` module unless a row names another. A class also catches its subclasses, so put the narrower class first. For example, `RateLimitError` also catches `EnforcedSpendLimitReachedError`.

    | To handle | Catch |
    | ----- | ----- |
    | One [error code](https://platform.claude.com/docs/en/api/errors#error-codes) | Its own class, such as `Anthropic::EnforcedSpendLimitReachedError` (see [Handle a specific error code](https://platform.claude.com/docs/en/api/handle-errors#handle-a-specific-error-code)) |
    | 400 | `BadRequestError` |
    | 401 | `AuthenticationError` |
    | 403 | `PermissionDeniedError` |
    | 404 | `NotFoundError` |
    | 409 | `ConflictError` |
    | 413 | `ContentTooLargeError` |
    | 422 | `UnprocessableEntityError` |
    | 429 | `RateLimitError` |
    | 504 | `GatewayTimeoutError` |
    | 529 | `OverloadedError` |
    | Every 5xx, such as 500, 504, and 529 | `InternalServerError` |
    | Every error response | `APIStatusError` |
    | An error event in a stream | `APIStatusError` |
    | A client timeout (the SDK stopped waiting) | `APITimeoutError` |
    | Every connection failure (including a client timeout and a connection that drops in mid-stream) | `APIConnectionError` |
    | Every error in this table | `APIError` |

    For a status that has no row, such as 402, catch `APIStatusError` and compare its `status`.

    The error’s `error_code` and `type` are symbols.

    To reach the underlying exception, see [Handling errors in Ruby](https://platform.claude.com/docs/en/cli-sdks-libraries/sdks/ruby#handling-errors).
  </Tab>

  <Tab title="Rust">
    A failed call returns a `CallError`, and a stream that fails after it starts returns a `StreamError`. These types are in the `anthropic` crate’s root, and `ErrorCode` is in `anthropic::error`. The first arm that matches wins, so put the narrower pattern first.

    | To handle | Match |
    | ----- | ----- |
    | One [error code](https://platform.claude.com/docs/en/api/errors#error-codes) | `CallError::Api(error) if error.error_code() == Some(&ErrorCode::EnforcedSpendLimitReached)` (see [Handle a specific error code](https://platform.claude.com/docs/en/api/handle-errors#handle-a-specific-error-code)) |
    | One HTTP status, such as 429 | `CallError::Api(error) if error.kind() == ApiErrorKind::RateLimit` |
    | Every 4xx | `CallError::Api(error) if error.is_client_error()` |
    | Every 5xx, such as 500, 504, and 529 | `CallError::Api(error) if error.is_server_error()` |
    | Every error response | `CallError::Api(error)` |
    | An error event in a stream | `StreamError::Event(error)` |
    | A client timeout (the SDK stopped waiting) | `CallError::Timeout(error)`, or `StreamError::Timeout(error)` in mid-stream |
    | A connection failure | `CallError::Connection(error)`, or `StreamError::Connection(error)` in mid-stream |

    For a status that has no `ApiErrorKind` variant, compare `error.status()`.

    For more, see [Handling errors in Rust](https://platform.claude.com/docs/en/cli-sdks-libraries/sdks/rust#handling-errors).
  </Tab>
</Tabs>

The tables match errors by HTTP status and error code, not by `error.type`:

* A 503 with `overloaded_error` counts as a 5xx, not as a 529.
* An error event in a stream never matches a status row or a code’s class. Its HTTP status is the stream’s 200 or is missing.

To go by `error.type` instead, check the error’s `type` (csharp: `Type`; go: `Type()`; java: `type()`; php: `getType()`; rust: `error_type()`) as in [Handle an error in a stream](https://platform.claude.com/docs/en/api/handle-errors#handle-an-error-in-a-stream).
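
The following sketch shows why the narrower class goes first and where a `type` check helps. The classes are local stand-ins that borrow names from the Python table, not the SDK’s own classes. Their constructor and the `describe` function are assumptions.

```python
from collections.abc import Callable


# Stand-ins for illustration only. With the SDK, use the classes in `anthropic`.
class APIStatusError(Exception):
    def __init__(self, status_code: int, type: str) -> None:
        super().__init__(type)
        self.status_code = status_code
        self.type = type


class RateLimitError(APIStatusError):
    pass


class EnforcedSpendLimitReachedError(RateLimitError):
    pass


class InternalServerError(APIStatusError):
    pass


class OverloadedError(InternalServerError):
    pass


def describe(call: Callable[[], object]) -> str:
    """Hypothetical handler that orders its except clauses narrowest first."""
    try:
        call()
        return "ok"
    except EnforcedSpendLimitReachedError:
        # Must come before RateLimitError, which would also catch it.
        return "spend cap"
    except RateLimitError:
        return "rate limit"
    except OverloadedError:
        return "overloaded"
    except InternalServerError as error:
        # A 503 with overloaded_error lands here, so check the type too.
        return "overloaded" if error.type == "overloaded_error" else "server error"
    except APIStatusError as error:
        # A status with no class of its own, such as 402.
        return f"status {error.status_code}"
```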

## Request ID

Every API response includes a unique `request-id` header with a value such as `req_018EeWyXxfu5pfWkrYcMdjWG`. The same identifier appears as the `request_id` field in [error response bodies](https://platform.claude.com/docs/en/api/errors#error-shapes). When you contact support about a specific request, include this ID so that your issue can be resolved faster.

On [Claude Platform on AWS](https://platform.claude.com/docs/en/build-with-claude/claude-platform-on-aws), responses include two request IDs: the AWS request ID (`x-amzn-requestid`, primary, indexed in CloudTrail) and the Anthropic request ID (`request-id`, secondary). Use the AWS request ID for CloudTrail lookups and the Anthropic request ID for Anthropic support tickets.
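
If you call the API with your own HTTP client, you can log both IDs from the response headers. This minimal sketch assumes the headers are available as a mapping. `request_ids` and its result keys are hypothetical names.

```python
from collections.abc import Mapping
from typing import Optional


def request_ids(headers: Mapping[str, str]) -> dict[str, Optional[str]]:
    """Hypothetical helper that reads both request IDs from response headers."""
    # HTTP header names are case-insensitive, so normalize them first.
    lowered = {name.lower(): value for name, value in headers.items()}
    return {
        "anthropic": lowered.get("request-id"),  # For Anthropic support tickets.
        "aws": lowered.get("x-amzn-requestid"),  # For CloudTrail; None if absent.
    }
```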

When the API returns an error response, read the ID from the SDK error in `request_id` (typescript: `requestID`; csharp, go: `RequestID`; java: `requestId()`; php: `getRequestID()`; rust: `request_id()`). For a sample, see [Catch errors by kind](https://platform.claude.com/docs/en/api/handle-errors#catch-errors-by-kind). When a request succeeds, read the ID from the response.

The Python, TypeScript, and Rust SDKs expose the request ID on top-level response objects, as `_request_id` (rust: `request_id()`). The C#, Go, Java, and PHP SDKs expose it through their raw-response accessors, and the Ruby SDK through [middleware](https://platform.claude.com/docs/en/cli-sdks-libraries/middleware).

In every SDK except Ruby, use `with_raw_response` (typescript: `.withResponse()`; java: `.withRawResponse()`; csharp: `WithRawResponse`; go: `option.WithResponseInto()`; php: `->raw`; rust: `.with_response()`) to read any other [response header](https://platform.claude.com/docs/en/api/overview#response-headers), such as `anthropic-organization-id` and [`anthropic-workspace-id`](https://platform.claude.com/docs/en/manage-claude/workspaces#identify-the-workspace-behind-an-api-response). In Ruby, use the same middleware. On Claude Platform on AWS, use the raw-response accessor to read the AWS request ID (`x-amzn-requestid`) as well:

<CodeGroup>
  ```bash cURL
  # -i prints the response headers, including request-id, before the body
  curl -sS -i https://api.anthropic.com/v1/messages \
    -H "x-api-key: $ANTHROPIC_API_KEY" \
    -H "anthropic-version: 2026-10-21" \
    -H "content-type: application/json" \
    -d '{
      "model": "claude-sonnet-5",
      "max_tokens": 1024,
      "messages": [{"role": "user", "content": "Hello, Claude"}]
    }'
  ```

  ```bash CLI
  # The request-id header is printed to stderr with --debug:
  ant --debug messages create \
    --model claude-sonnet-5 \
    --max-tokens 1024 \
    --message '{role: user, content: "Hello, Claude"}'
  ```

  ```python Python
  import anthropic

  client = anthropic.Anthropic()

  message = client.messages.create(
      model="claude-sonnet-5",
      max_tokens=1024,
      messages=[{"role": "user", "content": "Hello, Claude"}],
  )
  print(f"Request ID: {message._request_id}")
  ```

  ```typescript TypeScript
  import Anthropic from "@anthropic-ai/sdk";

  const client = new Anthropic();

  const message = await client.messages.create({
    model: "claude-sonnet-5",
    max_tokens: 1024,
    messages: [{ role: "user", content: "Hello, Claude" }]
  });
  console.log("Request ID:", message._request_id);
  ```

  ```csharp C#
  using Anthropic;
  using Anthropic.Models.Messages;

  AnthropicClient client = new();

  using var response = await client.WithRawResponse.Messages.Create(new MessageCreateParams
  {
      Model = Model.ClaudeSonnet5,
      MaxTokens = 1024,
      Messages = [new UserMessageParam { Content = "Hello, Claude" }]
  });
  Console.WriteLine($"Request ID: {response.RequestID}");
  ```

  ```go Go
  package main

  import (
  	"context"
  	"fmt"
  	"net/http"

  	"github.com/anthropics/anthropic-sdk-go/v2"
  	"github.com/anthropics/anthropic-sdk-go/v2/option"
  )

  func main() {
  	client := anthropic.NewClient()

  	// WithResponseInto stores the raw HTTP response here
  	var response *http.Response
  	_, err := client.Messages.New(
  		context.Background(),
  		anthropic.MessageNewParams{
  			Model:     anthropic.ModelClaudeSonnet5,
  			MaxTokens: 1024,
  			Messages: []anthropic.MessageParam{
  				anthropic.NewUserMessage(anthropic.NewTextBlock("Hello, Claude")),
  			},
  		},
  		option.WithResponseInto(&response),
  	)
  	if err != nil {
  		panic(err)
  	}

  	fmt.Println("Request ID:", response.Header.Get("request-id"))
  }
  ```

  ```java Java
  import com.anthropic.client.AnthropicClient;
  import com.anthropic.client.okhttp.AnthropicOkHttpClient;
  import com.anthropic.core.http.HttpResponseFor;
  import com.anthropic.models.messages.Message;
  import com.anthropic.models.messages.MessageCreateParams;
  import com.anthropic.models.messages.Model;

  void main() {
      AnthropicClient client = AnthropicOkHttpClient.fromEnv();

      HttpResponseFor<Message> response = client.messages().withRawResponse().create(
          MessageCreateParams.builder()
              .model(Model.CLAUDE_SONNET_5)
              .maxTokens(1024)
              .addUserMessage("Hello, Claude")
              .build()
      );

      IO.println("Request ID: " + response.requestId().orElse(null));
  }
  ```

  ```php PHP
  use Anthropic\Client;

  $client = new Client();

  $response = $client->messages->raw->create([
      'model' => 'claude-sonnet-5',
      'maxTokens' => 1024,
      'messages' => [['role' => 'user', 'content' => 'Hello, Claude']],
  ]);
  echo 'Request ID: ' . $response->getHeaderLine('request-id') . "\n";
  ```

  ```ruby Ruby
  require "anthropic"

  client = Anthropic::Client.new

  # Read response headers in per-request middleware, which receives the
  # raw HTTP response before the SDK parses it
  request_id = nil
  read_request_id = lambda do |request, call_next|
    response = call_next.call(request)
    # Keys in response.headers are lowercase
    request_id = response.headers["request-id"]
    response
  end

  client.messages.create(
    model: Anthropic::Model::CLAUDE_SONNET_5,
    max_tokens: 1024,
    messages: [{ role: "user", content: "Hello, Claude" }],
    request_options: { middleware: [read_request_id] }
  )
  puts "Request ID: #{request_id}"
  ```

  ```python Python (Claude Platform on AWS)
  from anthropic import AnthropicAWS

  client = AnthropicAWS(aws_region="us-west-2")

  response = client.messages.with_raw_response.create(
      model="claude-opus-5-6",
      max_tokens=1024,
      messages=[{"role": "user", "content": "Hello, Claude"}],
  )
  print(f"AWS request ID: {response.headers.get('x-amzn-requestid')}")
  message = response.parse()
  print(f"Anthropic request ID: {message._request_id}")
  ```

  ```typescript TypeScript (Claude Platform on AWS)
  import AnthropicAws from "@anthropic-ai/aws-sdk";

  const client = new AnthropicAws({ awsRegion: "us-west-2" });

  const { response: raw, request_id } = await client.messages
    .create({
      model: "claude-opus-5-6",
      max_tokens: 1024,
      messages: [{ role: "user", content: "Hello, Claude" }]
    })
    .withResponse();
  console.log("AWS request ID:", raw.headers.get("x-amzn-requestid"));
  console.log("Anthropic request ID:", request_id);
  ```

  ```rust Rust
  let client = Client::from_env()?;

  let question = MessageParam::user("Hello, Claude");
  let params = MessageCreateParams::builder()
      .model(Model::ClaudeSonnet5)
      .max_tokens(1024)
      .messages([question])
      .build();
  let message = client.messages().create(params).await?;
  println!("Request ID: {}", message.request_id().unwrap_or_default());
  ```
</CodeGroup>

For Claude Platform on AWS request-ID examples in other languages, see [Request IDs](https://platform.claude.com/docs/en/build-with-claude/claude-platform-on-aws#request-ids).

## Long requests

<Warning>
  Consider using the [streaming Messages API](https://platform.claude.com/docs/en/build-with-claude/streaming) or [Message Batches API](https://platform.claude.com/docs/en/api/messages/batches/create) for long-running requests, especially those over 10 minutes.
</Warning>

Avoid setting a large `max_tokens` value without using the [streaming Messages API](https://platform.claude.com/docs/en/build-with-claude/streaming) or [Message Batches API](https://platform.claude.com/docs/en/api/messages/batches/create):

* Some networks might drop idle connections after a variable period of time, which can cause the request to fail or time out before you receive a response from Anthropic.
* Networks differ in reliability. The [Message Batches API](https://platform.claude.com/docs/en/api/messages/batches/create) reduces the risk of network issues because you poll for results instead of holding an uninterrupted connection open.

If you are building a direct API integration, setting a [TCP socket keep-alive](https://tldp.org/HOWTO/TCP-Keepalive-HOWTO/programming.html) can reduce the impact of idle connection timeouts on some networks.
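The following minimal sketch shows one way to turn on keep-alive for a socket with Python’s standard library. The `enable_keepalive` helper is hypothetical, and its timing values are illustrative assumptions, not recommended settings.

```python
import socket


def enable_keepalive(
    sock: socket.socket, idle: int = 60, interval: int = 30, probes: int = 4
) -> None:
    """Hypothetical helper: turn on TCP keep-alive for a socket."""
    sock.setsockopt(socket.SOL_SOCKET, socket.SO_KEEPALIVE, 1)

    # Assumed values: idle seconds before the first probe, seconds between
    # probes, and unanswered probes before the connection is dropped.
    tuning = (
        ("TCP_KEEPIDLE", idle),
        ("TCP_KEEPINTVL", interval),
        ("TCP_KEEPCNT", probes),
    )
    for name, value in tuning:
        # These options are platform-specific, so skip any that are missing.
        option = getattr(socket, name, None)
        if option is not None:
            sock.setsockopt(socket.IPPROTO_TCP, option, value)
```

Keep-alive helps only if the first probe goes out before the network’s idle timeout, so choose an `idle` value below that timeout.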

The [Anthropic SDK](https://platform.claude.com/docs/en/cli-sdks-libraries/overview) checks that your non-streaming Messages API requests aren’t expected to exceed a 10-minute timeout. It also sets the TCP keep-alive socket option.

If you don’t need to process events incrementally, the SDK can consume the stream for you and return the complete `Message` object, identical to what a non-streaming call returns:

<CodeGroup exclude="shell:cURL">
  <CodeGroupItem language="cURL">
    A curl request prints the raw stream events and can’t combine them into the final message. To get the complete `Message` object from a stream, use the [Anthropic SDK](https://platform.claude.com/docs/en/cli-sdks-libraries/overview).
  </CodeGroupItem>

  ```bash CLI
  # The CLI streams events; --format jsonl emits one event on each line
  ant messages create --stream --format jsonl <<'YAML'
  model: claude-sonnet-5
  max_tokens: 128000
  messages:
    - role: user
      content: Write a detailed analysis...
  YAML
  ```

  ```python Python
  import anthropic

  client = anthropic.Anthropic()

  with client.messages.stream(
      max_tokens=128000,
      messages=[{"role": "user", "content": "Write a detailed analysis..."}],
      model="claude-sonnet-5",
  ) as stream:
      message = stream.get_final_message()

  print(next(block.text for block in message.content if block.type == "text"))
  ```

  ```typescript TypeScript
  import Anthropic from "@anthropic-ai/sdk";

  const client = new Anthropic();

  const stream = client.messages.stream({
    max_tokens: 128000,
    messages: [{ role: "user", content: "Write a detailed analysis..." }],
    model: "claude-sonnet-5"
  });

  const message = await stream.finalMessage();
  const textBlock = message.content.find((block) => block.type === "text");
  if (textBlock && textBlock.type === "text") {
    console.log(textBlock.text);
  }
  ```

  ```csharp C#
  AnthropicClient client = new();

  var parameters = new MessageCreateParams
  {
      Model = Model.ClaudeSonnet5,
      MaxTokens = 128000,
      Messages = [new UserMessageParam { Content = "Write a detailed analysis..." }]
  };

  var message = await client.Messages.CreateStreaming(parameters).Aggregate();
  Console.WriteLine(message);
  ```

  ```go Go
  client := anthropic.NewClient()

  stream := client.Messages.NewStreaming(context.TODO(), anthropic.MessageNewParams{
  	Model:     anthropic.ModelClaudeSonnet5,
  	MaxTokens: 128000,
  	Messages: []anthropic.MessageParam{
  		anthropic.NewUserMessage(anthropic.NewTextBlock("Write a detailed analysis...")),
  	},
  })

  message := anthropic.Message{}
  for stream.Next() {
  	event := stream.Current()
  	if err := message.Accumulate(event); err != nil {
  		log.Fatal(err)
  	}
  }
  if err := stream.Err(); err != nil {
  	log.Fatal(err)
  }

  for _, block := range message.Content {
  	if textBlock, ok := block.AsAny().(anthropic.TextBlock); ok {
  		fmt.Println(textBlock.Text)
  		break
  	}
  }
  ```

  ```java Java
  import com.anthropic.client.AnthropicClient;
  import com.anthropic.client.okhttp.AnthropicOkHttpClient;
  import com.anthropic.helpers.MessageAccumulator;
  import com.anthropic.models.messages.ContentBlock;
  import com.anthropic.models.messages.Message;
  import com.anthropic.models.messages.MessageCreateParams;
  import com.anthropic.models.messages.Model;

  void main() {
      AnthropicClient client = AnthropicOkHttpClient.fromEnv();

      MessageCreateParams params = MessageCreateParams.builder()
          .model(Model.CLAUDE_SONNET_5)
          .maxTokens(128000L)
          .addUserMessage("Write a detailed analysis...")
          .build();

      MessageAccumulator accumulator = MessageAccumulator.create();
      try (var streamResponse = client.messages().createStreaming(params)) {
          streamResponse.stream().forEach(accumulator::accumulate);
      }

      Message message = accumulator.message();
      message.content().stream()
          .filter(ContentBlock::isText)
          .findFirst()
          .flatMap(ContentBlock::text)
          .ifPresent(textBlock -> IO.println(textBlock.text()));
  }
  ```

  ```php PHP
  use Anthropic\Client;
  use Anthropic\Lib\Streaming\MessageAccumulator;

  $client = new Client();

  $stream = $client->messages->createStream(
      model: 'claude-sonnet-5',
      maxTokens: 128000,
      messages: [['role' => 'user', 'content' => 'Write a detailed analysis...']],
  );

  $accumulator = MessageAccumulator::forMessages();
  foreach ($stream as $event) {
      $accumulator->accumulate($event);
  }

  // Print the first text block (array_find requires PHP 8.4 or later)
  echo array_find($accumulator->message()->content, static fn ($block): bool => $block->type === 'text')->text;
  ```

  ```ruby Ruby
  require "anthropic"

  client = Anthropic::Client.new

  message = client.messages.stream(
    model: Anthropic::Model::CLAUDE_SONNET_5,
    max_tokens: 128000,
    messages: [{ role: "user", content: "Write a detailed analysis..." }]
  ).accumulated_message

  # Print the first text block (the implicit `it` parameter requires Ruby 3.4 or later)
  puts message.content.find { it.type == :text }.text
  ```

  ```rust Rust
  let client = Client::from_env()?;

  let question = MessageParam::user("Write a detailed analysis...");
  let params = MessageCreateParams::builder()
      .model(Model::ClaudeSonnet5)
      .max_tokens(128_000)
      .messages([question])
      .build();
  let stream = client.messages().create_stream(params).accumulate().await?;
  let message = stream.final_message().await?;

  println!("{}", message.text());
  ```
</CodeGroup>

See [Get the final message without handling events](https://platform.claude.com/docs/en/build-with-claude/streaming#get-the-final-message-without-handling-events) for more details.

If a request can reach the server’s time limit, you can enable Resumable Messages, which are in beta. A request that reaches the limit then ends in a 200 response with `stop_reason: "server_timeout"` instead of a `timeout_error`. To enable them, see [Resumable Messages](https://platform.claude.com/docs/en/build-with-claude/resumption). For the limit and the exceptions, see [Server timeout](https://platform.claude.com/docs/en/build-with-claude/resumption-requests#server-timeout).
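Because the time limit can surface as either a 200 response or an error, checking only the HTTP status can miss it. This minimal sketch checks both forms. The `hit_server_timeout` helper is hypothetical, and it assumes `body` is the parsed JSON response.

```python
def hit_server_timeout(status_code: int, body: dict) -> bool:
    """Hypothetical helper: did this response reach the server's time limit?"""
    if status_code == 200:
        # With Resumable Messages, the limit shows up as a stop reason.
        return body.get("stop_reason") == "server_timeout"
    # Assumption: otherwise the body has the standard error shape.
    return body.get("error", {}).get("type") == "timeout_error"
```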

## Common validation errors

### Prefill not supported

Claude 4.6 and later models and [Claude Mythos Preview](https://anthropic.com/glasswing) don’t support prefilling assistant messages. Sending any of these models a request that ends with a prefilled assistant message returns a 400 `invalid_request_error`:

```json
{
  "type": "error",
  "error": {
    "type": "invalid_request_error",
    "message": "This model does not support assistant message prefill. The conversation must end with a user message."
  }
}
```

Instead, use system prompt instructions or, on models that support them, [structured outputs](https://platform.claude.com/docs/en/build-with-claude/structured-outputs) through [`output_config.format`](https://platform.claude.com/docs/en/build-with-claude/structured-outputs#usage).
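As a minimal sketch of the system prompt option, the hypothetical `prefill_to_instruction` helper removes a trailing assistant message and asks for the same opening text in `system`. It assumes that the prefill and `system` are plain strings, and the instruction wording is only an example.

```python
def prefill_to_instruction(request: dict) -> dict:
    """Hypothetical helper: replace a prefill with a system instruction."""
    messages = request["messages"]
    if not messages or messages[-1]["role"] != "assistant":
        return request  # No prefill, so nothing to change.

    # Assumption: the prefill content and the system prompt are strings.
    instruction = f"Begin your response with: {messages[-1]['content']}"
    system = request.get("system")
    return {
        **request,
        "messages": messages[:-1],  # Drop the trailing assistant message.
        "system": f"{system}\n\n{instruction}" if system else instruction,
    }
```

An instruction steers the model but doesn’t guarantee the opening text, so validate the output if your code depends on it.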

### Thinking blocks cannot be modified

If thinking blocks in the request don’t match what the API returned, the request can get a 400 `invalid_request_error`. The error message starts with the position of the offending block (for example, `messages.1.content.0`) and contains:

```text wrap
`thinking` or `redacted_thinking` blocks in the latest assistant message cannot be modified. These blocks must remain as they were in the original response.
```

With tool use, pass back every `thinking` and `redacted_thinking` block from the assistant turn exactly as received, including blocks whose `thinking` field is empty. If your application filters content blocks by type before resending, keep both `thinking` and `redacted_thinking`. This failure differs from a failed [prefix check](https://platform.claude.com/docs/en/build-with-claude/preserved-thinking/prefix-checks#prefix-check), whose error says that a block is bound to a different conversation, so setting `prefix_mismatch_behavior` might not clear it. See the [fix for modified thinking blocks](https://platform.claude.com/docs/en/build-with-claude/thinking-troubleshooting#error-thinking-blocks-modified) in Thinking troubleshooting.
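The following minimal sketch shows a type filter that always keeps both thinking block types. The `blocks_to_resend` helper and its `keep_types` parameter are hypothetical, and the sketch assumes each content block is a dictionary.

```python
THINKING_TYPES = {"thinking", "redacted_thinking"}


def blocks_to_resend(content: list[dict], keep_types: set[str]) -> list[dict]:
    """Hypothetical helper: filter blocks by type without losing thinking."""
    allowed = keep_types | THINKING_TYPES
    # Match on type only, so a block with an empty `thinking` field survives.
    # Blocks are returned unmodified and in their original order.
    return [block for block in content if block["type"] in allowed]
```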

### Extended thinking not supported

Claude 4.7 and later models don’t support extended thinking. Sending `thinking: {"type": "enabled"}` to any of these models returns a 400 `invalid_request_error`:

```text wrap
"thinking.type.enabled" is not supported for this model. Use "thinking.type.adaptive" and "output_config.effort" to control thinking behavior.
```

Use [adaptive thinking](https://platform.claude.com/docs/en/build-with-claude/thinking/adaptive) instead. For the parameter mapping, see [Extended thinking migration](https://platform.claude.com/docs/en/build-with-claude/extended-thinking/migration). To fix the error from its symptom, see [Extended thinking not supported](https://platform.claude.com/docs/en/build-with-claude/extended-thinking/troubleshooting#extended-thinking-not-supported) in Extended thinking troubleshooting.

### Adaptive thinking not supported

Models that support only extended thinking (Claude 4.5 and earlier models) reject `thinking: {"type": "adaptive"}` with a 400 `invalid_request_error`:

```text wrap
adaptive thinking is not supported on this model
```

Use `thinking: {"type": "enabled", "budget_tokens": N}` on these models. For the configuration, see [Extended thinking](https://platform.claude.com/docs/en/build-with-claude/extended-thinking). To fix the error from its symptom, see the [fix for the adaptive thinking error](https://platform.claude.com/docs/en/build-with-claude/thinking-troubleshooting#error-thinking-type-adaptive) in Thinking troubleshooting.
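If your application calls both older and newer models, one approach is to build the thinking fields from a capability flag. In this minimal sketch, `thinking_params` and `supports_adaptive` are hypothetical names, and you supply the flag for each model yourself.

```python
def thinking_params(supports_adaptive: bool, effort: str, budget_tokens: int) -> dict:
    """Hypothetical helper: request fields that turn thinking on."""
    # Assumption: the caller knows whether the model accepts adaptive thinking.
    if supports_adaptive:
        return {
            "thinking": {"type": "adaptive"},
            "output_config": {"effort": effort},
        }
    # Models that support only extended thinking take a token budget instead.
    return {"thinking": {"type": "enabled", "budget_tokens": budget_tokens}}
```

Merge the returned fields into the request body alongside `model`, `max_tokens`, and `messages`.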

### Thinking cannot be disabled

Sending `thinking: {"type": "disabled"}` to a [model with thinking always on](https://platform.claude.com/docs/en/build-with-claude/thinking/reference/configuration#thinking-types-by-model) returns a 400 `invalid_request_error`:

```text wrap
"thinking.type.disabled" is not supported for this model. Use "thinking.type.adaptive" and to minimize thinking, set "output_config.effort" to "low".
```

Omit the `thinking` field (`Thinking` in C# and Go) to use adaptive thinking. To reduce cost or latency, lower the [effort](https://platform.claude.com/docs/en/build-with-claude/effort) level. If your goal is to hide the thinking text, always-on models already [omit it by default](https://platform.claude.com/docs/en/build-with-claude/thinking/reference/configuration#display-defaults-by-model).

On [Claude Mythos Preview](https://anthropic.com/glasswing), the only always-on model that accepts extended thinking, the fix is the same, but the message reads:

```text wrap
"thinking.type.disabled" is not supported for this model. Thinking defaults to adaptive mode when not specified; use "thinking.type.enabled" with "budget_tokens" for extended thinking.
```

Claude Sonnet 5.5 also rejects `"disabled"`, with this message:

```text wrap
To turn thinking off on this model, send "thinking": {"type": "between_tools"} instead of {"type": "disabled"}. The model does not think before responding. The short updates it writes between tool calls come back as thinking blocks.
```

To turn off up-front thinking on Claude Sonnet 5.5, send `thinking: {"type": "between_tools"}` at `high` effort or below.
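The two replacements for `"disabled"` can be sketched as a single request rewrite. The `reduce_thinking` helper and its `accepts_between_tools` flag are hypothetical, and setting `high` when no effort is given is an assumption of this sketch.

```python
def reduce_thinking(request: dict, accepts_between_tools: bool) -> dict:
    """Hypothetical helper: minimize thinking without sending "disabled"."""
    updated = {key: value for key, value in request.items() if key != "thinking"}
    output_config = dict(updated.get("output_config", {}))

    if accepts_between_tools:
        updated["thinking"] = {"type": "between_tools"}
        # between_tools needs high effort or below. Assumption: use "high"
        # when the effort is unset or too high.
        if output_config.get("effort") in (None, "xhigh", "max"):
            output_config["effort"] = "high"
    else:
        # Always-on model: leave `thinking` out and lower the effort.
        output_config["effort"] = "low"

    updated["output_config"] = output_config
    return updated
```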

### Effort not supported while thinking is off

[Some models limit effort](https://platform.claude.com/docs/en/build-with-claude/thinking/turn-off/troubleshooting#effort-too-high) when you turn thinking off with `"disabled"` or `"between_tools"`. Setting [effort](https://platform.claude.com/docs/en/build-with-claude/effort) to `xhigh` or `max` then returns a 400 `invalid_request_error`:

```text wrap
output_config.effort 'xhigh' is not supported when thinking is disabled on this model. Use effort 'high' or below, or enable thinking.
```

On these models, [changing effort mid-conversation](https://platform.claude.com/docs/en/build-with-claude/thinking/turn-off/troubleshooting#effort-changed-during-the-conversation) with thinking off also returns a 400 error. The error names the position of the message that set the new level:

```text wrap
messages.N: output_config.effort 'low' differs from the 'high' in effect before it; effort cannot change when thinking is disabled on this model. Use effort 'high', or enable thinking.
```

Both errors have the same fixes:

* **To keep thinking off:** Stay at one effort level, `high` or below.
* **To use higher effort or change it between turns:** Omit the `thinking` field (`Thinking` in C# and Go) or send `thinking: {"type": "adaptive"}`. Don’t send `"enabled"`, which these models reject.
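You can check both rules before you send a request. This minimal sketch assumes the model is one that limits effort, and that `efforts` lists the effort levels used in the conversation, in order. The `effort_problems` helper is hypothetical.

```python
THINKING_OFF = {"disabled", "between_tools"}
TOO_HIGH = {"xhigh", "max"}


def effort_problems(thinking_type: str, efforts: list[str]) -> list[str]:
    """Hypothetical helper: list effort settings likely to return a 400."""
    if thinking_type not in THINKING_OFF:
        return []  # Both rules apply only while thinking is off.

    problems = []
    if any(effort in TOO_HIGH for effort in efforts):
        problems.append("effort is above 'high'")
    if len(set(efforts)) > 1:
        problems.append("effort changes during the conversation")
    return problems
```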

### `between_tools` not supported

Sending `thinking: {"type": "between_tools"}` to any model other than Claude Sonnet 5.5 returns a 400 `invalid_request_error` whose message starts with:

```text wrap
"thinking.type.between_tools" is not supported for this model.
```

Omit the `thinking` field (`Thinking` in C# and Go) or send a [value that your model accepts](https://platform.claude.com/docs/en/build-with-claude/thinking/reference/configuration#thinking-types-by-model). To minimize thinking on a model where it’s always on, set [effort](https://platform.claude.com/docs/en/build-with-claude/effort) to `low`. If you’re moving to Claude Sonnet 5.6, see the [`between_tools` error](https://platform.claude.com/docs/en/build-with-claude/thinking/turn-off/troubleshooting#between-tools-not-supported) in Turn off thinking troubleshooting.

### Forced tool use not supported

[Models that don’t support forced tool use](https://platform.claude.com/docs/en/agents-and-tools/tool-use/define-tools#forcing-tool-use) reject `tool_choice: {"type": "any"}` and `tool_choice: {"type": "tool", "name": "..."}`, including on the [token counting endpoint](https://platform.claude.com/docs/en/build-with-claude/token-counting). The request returns a 400 `invalid_request_error`:

```text wrap
tool_choice: type "tool" and "any" are not supported for this model.
```

These models accept `auto` (the default) and `none`. To replace a forced call, use `auto` with the approach that fits your goal:

* **To steer Claude to a tool:** Ask for the tool in a `user` message, and check that Claude calls it.
* **To keep tool inputs schema-valid:** Use [strict tool use](https://platform.claude.com/docs/en/agents-and-tools/tool-use/strict-tool-use).
* **To get the response itself in a fixed JSON shape:** Use [structured outputs](https://platform.claude.com/docs/en/build-with-claude/structured-outputs).
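As a minimal sketch of steering Claude to a tool, the following code switches to `auto`, asks for the tool in a `user` message, and checks the response. The `steer_to_tool` and `called_tool` helpers are hypothetical, the prompt wording is only an example, and `message` is assumed to be the parsed JSON response.

```python
def steer_to_tool(request: dict, tool_name: str) -> dict:
    """Hypothetical helper: replace a forced call with auto plus a request."""
    # Assumption: this wording is an example, not a required phrase.
    ask = {"role": "user", "content": f"Use the {tool_name} tool to answer."}
    return {
        **request,
        "tool_choice": {"type": "auto"},
        "messages": [*request["messages"], ask],
    }


def called_tool(message: dict, tool_name: str) -> bool:
    """Hypothetical helper: did the response call the requested tool?"""
    return any(
        block["type"] == "tool_use" and block["name"] == tool_name
        for block in message["content"]
    )
```

With `auto`, the call isn’t guaranteed, so decide how your application retries or falls back when `called_tool` returns `False`.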

### Computer use tool version not supported

Sending a [computer use](https://platform.claude.com/docs/en/agents-and-tools/tool-use/computer-use-tool) tool version that the model doesn’t accept returns a 400 error, even with that version’s beta header. For example, with Claude Opus 5.5 on the Claude API, the `invalid_request_error` message starts with:

```text wrap
'claude-opus-5-5' does not support tool types: computer_20251124.
```

Send a version that your model accepts:

* **The computer use toolset:** On a [model that supports it](https://platform.claude.com/docs/en/agents-and-tools/tool-use/computer-use-tool#feature-availability), replace `computer_20251124` or `computer_20250124` with `computer_toolset_20260801`. Then, make the other changes in [Migrate from `computer_20251124`](https://platform.claude.com/docs/en/agents-and-tools/tool-use/computer-use-tool#migrate-from-computer-20251124).
* **An earlier version:** Use the [earlier tool version](https://platform.claude.com/docs/en/agents-and-tools/tool-use/computer-use-tool#earlier-tool-versions) listed for your model and platform, if there is one.

The Claude API returns the same message for any Anthropic-defined tool type that the model doesn’t support. The message lists the accepted types after `Did you mean one of`.
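To find which entries in `tools` caused the error, you can read the rejected type from the message. This minimal sketch handles a message like the one above, which names one type followed by a period. The `rejected_tools` helper is hypothetical.

```python
import re

REJECTED = re.compile(r"does not support tool types: ([^.]+)\.")


def rejected_tools(tools: list[dict], error_message: str) -> list[dict]:
    """Hypothetical helper: return the tools whose type the error names."""
    match = REJECTED.search(error_message)
    if match is None:
        return []
    rejected_type = match.group(1).strip()
    return [tool for tool in tools if tool.get("type") == rejected_type]
```

Message text can change, so this kind of parsing suits logging and diagnostics better than control flow.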

### Thinking block bound to a different conversation

This 400 `invalid_request_error` means a thinking block you sent back failed the [prefix check](https://platform.claude.com/docs/en/build-with-claude/preserved-thinking/prefix-checks#prefix-check). Compare `system`, `tools`, and the messages before the block with what you sent when the model produced it. For which changes matter, see [What counts as a change](https://platform.claude.com/docs/en/build-with-claude/preserved-thinking/prefix-checks#what-counts-as-an-edit). The error message starts with the position of the first failing block:

```text wrap
messages.{i}.content.{j}: Invalid `signature` in `thinking` block. The block is bound to a different conversation. Remove the block, or set `thinking.block_binding.prefix_mismatch_behavior` to "drop_block".
```

Resending the same history fails the same way. Fixing the code that made the edit doesn’t help this conversation if the edit is still in its history. To continue, do one of the following:

* Send the `thinking-binding-controls-2026-08-01` beta header and set `thinking.block_binding.prefix_mismatch_behavior` to `"drop_block"`, on the retry and on every later request in that conversation. On Claude Sonnet 5.5 and Claude Haiku 5.5, `block_binding` works only with `thinking: {"type": "adaptive"}`.
* Strip the block the error names and every `thinking` and `redacted_thinking` block after it, in that message and in every later message. Retry, and leave the stripped blocks out of later requests.
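The stripping option can be sketched as follows. The `strip_thinking_from` helper is hypothetical. It assumes `error_message` is the `message` string from the error body and that `messages` is the list you sent.

```python
import re

POSITION = re.compile(r"messages\.(\d+)\.content\.(\d+):")
THINKING_TYPES = {"thinking", "redacted_thinking"}


def strip_thinking_from(messages: list[dict], error_message: str) -> list[dict]:
    """Hypothetical helper: drop the failing thinking block and all later ones."""
    match = POSITION.match(error_message)
    if match is None:
        raise ValueError("error message does not start with a block position")
    start = (int(match.group(1)), int(match.group(2)))

    result = []
    for i, message in enumerate(messages):
        content = message["content"]
        if isinstance(content, list):  # String content has no blocks to strip.
            # Keep everything before the failing block. From that block on,
            # keep only blocks that are not thinking blocks.
            content = [
                block
                for j, block in enumerate(content)
                if (i, j) < start or block["type"] not in THINKING_TYPES
            ]
        result.append({**message, "content": content})
    return result
```

Store the returned list as the conversation history so the stripped blocks stay out of later requests. The sketch doesn’t handle a message that contained only thinking blocks, which ends up with an empty `content` list.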

To stop new conversations from failing, [keep the history append-only](https://platform.claude.com/docs/en/build-with-claude/preserved-thinking/prefix-checks#what-to-check). See the [fix for an invalid thinking block signature](https://platform.claude.com/docs/en/build-with-claude/thinking-troubleshooting#error-thinking-block-signature) in Thinking troubleshooting.

Sending `thinking.block_binding` without the `thinking-binding-controls-2026-08-01` [beta header](https://platform.claude.com/docs/en/api/beta-headers) returns a 400 `invalid_request_error` whose message ends in:

```text wrap
block_binding: Extra inputs are not permitted
```

Add the header, turn thinking on, or remove the field.
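Setting the header and the field in one place keeps them from being sent separately. In this minimal sketch for a direct HTTP integration, `with_drop_block` is a hypothetical helper, and falling back to adaptive thinking when the body has no `thinking` field is an assumption.

```python
BETA = "thinking-binding-controls-2026-08-01"


def with_drop_block(headers: dict, body: dict) -> tuple[dict, dict]:
    """Hypothetical helper: add the beta header and block_binding together."""
    # Keep any beta names already in the comma-separated header value.
    current = headers.get("anthropic-beta", "")
    betas = [name.strip() for name in current.split(",") if name.strip()]
    if BETA not in betas:
        betas.append(BETA)

    # Assumption: use adaptive thinking when the body does not set a type.
    thinking = dict(body.get("thinking", {"type": "adaptive"}))
    thinking["block_binding"] = {"prefix_mismatch_behavior": "drop_block"}

    return (
        {**headers, "anthropic-beta": ",".join(betas)},
        {**body, "thinking": thinking},
    )
```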

### Data retention required

Some [models require 30-day data retention](https://platform.claude.com/docs/en/manage-claude/api-and-data-retention#model-specific-data-retention-requirements). If your [legacy zero data retention (Legacy ZDR)](https://platform.claude.com/docs/en/manage-claude/api-and-data-retention#zero-data-retention-zdr-scope) arrangement doesn’t cover the model you call, the Claude API returns a 400 `invalid_request_error`:

```text wrap
In order to access this model, your organization or workspace must have data retention enabled.
```

For Claude Mythos models, the error is a 404 `not_found_error` instead. A 404 can also mean that you don’t have access to the model, so ask your account team to confirm your access before you turn on retention.

To use the model with data retention, call it from a [workspace with 30-day retention enabled](https://platform.claude.com/docs/en/manage-claude/api-and-data-retention#enable-30-day-retention-for-a-workspace). That setting covers the workspace’s requests to every model.

To keep zero data retention, do one of the following:

* Use [Enterprise Frontier Safeguards](https://platform.claude.com/docs/en/manage-claude/enterprise-frontier-safeguards/overview), if your organization qualifies for it.
* For Claude Opus 5.6, check whether your organization can [become eligible under Legacy ZDR](https://platform.claude.com/docs/en/manage-claude/api-and-data-retention#legacy-zdr-eligibility).
* Use a model that doesn’t require data retention, such as Claude Opus 5.5.

### Outbound web identity federation disabled (Claude Platform on AWS)

If every request to [Claude Platform on AWS](https://platform.claude.com/docs/en/build-with-claude/claude-platform-on-aws) returns `"Outbound web identity federation is disabled for your account"`, run `aws iam enable-outbound-web-identity-federation` once for each AWS account. See [Enable outbound web identity federation](https://platform.claude.com/docs/en/build-with-claude/claude-platform-on-aws#enable-outbound-web-identity-federation) for details.

## TLS handshake errors

The certificates for `api.anthropic.com`, `platform.claude.com`, and `claude.ai` are changing to P-384 keys. Most clients need no changes. Check now that your client or proxy supports P-384, and remove any leaf or intermediate certificate pins.

### Test for P-384 support

Request `https://code.claude.com/docs`, which uses P-384, with the same client, proxy, and TLS settings that you use for Claude. If the handshake fails with an error such as `wrong curve`, enable TLS 1.3 (recommended) or the P-384 curve (`secp384r1`). The Claude API will require TLS 1.3 in the future.

On a proxy or gateway, apply either fix to its outgoing connections. Keep your existing TLS versions and curves enabled, because turning them off can break connections.
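The following minimal sketch runs the test with Python’s standard library. The `allows_tls13` and `tls_error` helpers are hypothetical, and the result reflects your Claude traffic only if you pass the same `ssl.SSLContext` and proxy settings that your client uses.

```python
import ssl
import urllib.error
import urllib.request
from typing import Optional

TEST_URL = "https://code.claude.com/docs"


def allows_tls13(context: ssl.SSLContext) -> bool:
    """Hypothetical helper: does the maximum version setting permit TLS 1.3?"""
    return ssl.HAS_TLSv1_3 and context.maximum_version in (
        ssl.TLSVersion.TLSv1_3,
        ssl.TLSVersion.MAXIMUM_SUPPORTED,
    )


def tls_error(context: ssl.SSLContext, url: str = TEST_URL) -> Optional[str]:
    """Hypothetical helper: return the TLS error text, or None if there is none."""
    try:
        with urllib.request.urlopen(url, context=context, timeout=10):
            return None
    except urllib.error.HTTPError:
        return None  # An HTTP status arrived, so the handshake completed.
    except urllib.error.URLError as error:
        if isinstance(error.reason, ssl.SSLError):
            return str(error.reason)
        raise  # DNS or connection failure, not a TLS problem.
```

For example, call `tls_error(ssl.create_default_context())` and look for text such as `wrong curve` in the result. If a proxy terminates TLS, this call sees only the connection to the proxy, so also check the proxy’s logs for its outgoing handshake.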

## Next steps

<CardGroup cols={3}>
  <Card title="Thinking troubleshooting" icon="wrench" href="https://platform.claude.com/docs/en/build-with-claude/thinking-troubleshooting">
    Fix empty or missing thinking blocks, cut-off answers, lost cache hits, and errors about thinking blocks.
  </Card>

  <Card title="Rate limits" icon="gauge" href="https://platform.claude.com/docs/en/api/rate-limits">
    Learn about the limits on how much an organization can use the Claude API, which mitigate misuse and manage capacity.
  </Card>

  <Card title="Handle errors" icon="code" href="https://platform.claude.com/docs/en/api/handle-errors">
    Use the SDK to catch Claude API errors by error code, HTTP status, or connection failure, and handle errors that arrive in a stream.
  </Card>
</CardGroup>