---
title: Handle errors
url: https://platform.claude.com/docs/en/api/handle-errors
description: Use the SDK to catch Claude API errors by error code, HTTP status, or connection failure, and to handle errors that arrive in a stream.
---

Use the SDK to catch Claude API errors by error code, HTTP status, or connection failure, and to handle errors that arrive in a stream. To learn what each error means, or to call the API without the SDK, see [Claude API errors](https://platform.claude.com/docs/en/api/errors).

<Note>
  The examples on this page need the [latest version of the SDK](https://platform.claude.com/docs/en/cli-sdks-libraries/overview#latest-versions).
</Note>

## Catch errors by kind

This example handles one [error code](https://platform.claude.com/docs/en/api/errors#error-codes), one HTTP status, a connection failure, and every other error response:

<CodeGroup exclude="shell:cURL, shell:CLI">
  ```python Python
  import anthropic

  client = anthropic.Anthropic()

  try:
      client.messages.create(
          model="claude-opus-5-6",
          max_tokens=1024,
          messages=[{"role": "user", "content": "Hello, Claude"}],
      )
  except anthropic.EnforcedSpendLimitReachedError as e:
      # One error code: enforced_spend_limit_reached
      print("Monthly spend cap reached:", e.api_message)
  except anthropic.RateLimitError as e:
      # One HTTP status: any other 429
      print("Rate limited. Request ID:", e.request_id)
  except anthropic.APIConnectionError:
      # An error with no response, such as a network failure or a timeout
      print("Connection failed")
  except anthropic.APIStatusError as e:
      # Every other error response
      print(e.status_code)  # HTTP status
      print(e.type)  # error.type
      print(e.api_message)  # error.message
      print(e.error_code)  # error.details.error_code if any
      print(e.details)  # error.details if any
      print(e.request_id)  # request_id
  ```

  ```typescript TypeScript
  import Anthropic from "@anthropic-ai/sdk";

  const client = new Anthropic();

  try {
    await client.messages.create({
      model: "claude-opus-5-6",
      max_tokens: 1024,
      messages: [{ role: "user", content: "Hello, Claude" }]
    });
  } catch (err) {
    if (err instanceof Anthropic.EnforcedSpendLimitReachedError) {
      // One error code: enforced_spend_limit_reached
      console.log("Monthly spend cap reached:", err.apiMessage);
    } else if (err instanceof Anthropic.RateLimitError) {
      // One HTTP status: any other 429
      console.log("Rate limited. Request ID:", err.requestID);
    } else if (err instanceof Anthropic.APIConnectionError) {
      // An error with no response, such as a network failure or a timeout
      console.log("Connection failed");
    } else if (err instanceof Anthropic.APIError) {
      // Every other error response
      console.log(err.status); // HTTP status
      console.log(err.type); // error.type
      console.log(err.apiMessage); // error.message
      console.log(err.errorCode); // error.details.error_code if any
      console.log(err.details); // error.details if any
      console.log(err.requestID); // request_id
    } else {
      throw err;
    }
  }
  ```

  ```csharp C#
  using Anthropic;
  using Anthropic.Exceptions;
  using Anthropic.Models;
  using Anthropic.Models.Messages;

  AnthropicClient client = new();

  try
  {
      await client.Messages.Create(new MessageCreateParams
      {
          Model = Model.ClaudeOpus5_6,
          MaxTokens = 1024,
          Messages = [new UserMessageParam { Content = "Hello, Claude" }]
      });
  }
  catch (AnthropicEnforcedSpendLimitReachedException e)
  {
      // One error code: enforced_spend_limit_reached
      Console.WriteLine($"Monthly spend cap reached: {e.ApiMessage}");
  }
  catch (AnthropicRateLimitException e)
  {
      // One HTTP status: any other 429
      Console.WriteLine($"Rate limited. Request ID: {e.RequestID}");
  }
  catch (Exception e) when (e is AnthropicIOException or TaskCanceledException)
  {
      // An error with no response, such as a network failure or a timeout
      Console.WriteLine("Connection failed");
  }
  catch (AnthropicApiException e)
  {
      // Every other error response
      Console.WriteLine((int)e.StatusCode); // HTTP status
      Console.WriteLine(e.Type?.Raw()); // error.type
      Console.WriteLine(e.ApiMessage); // error.message
      Console.WriteLine(e.ErrorCode); // error.details.error_code if any
      Console.WriteLine(e.Details); // error.details if any
      Console.WriteLine(e.RequestID); // request_id
  }
  ```

  ```go Go
  package main

  import (
  	"context"
  	"errors"
  	"fmt"
  	"net/http"

  	"github.com/anthropics/anthropic-sdk-go/v2"
  )

  func main() {
  	client := anthropic.NewClient()

  	_, err := client.Messages.New(context.TODO(), anthropic.MessageNewParams{
  		Model:     anthropic.ModelClaudeOpus5_6,
  		MaxTokens: 1024,
  		Messages: []anthropic.MessageParam{
  			anthropic.NewUserMessage(anthropic.NewTextBlock("Hello, Claude")),
  		},
  	})

  	// The Go SDK has one error type. Branch on the error's code and status.
  	var apierr *anthropic.Error
  	if errors.As(err, &apierr) {
  		switch {
  		case apierr.ErrorCode() == anthropic.ErrorCodeEnforcedSpendLimitReached:
  			// One error code: enforced_spend_limit_reached
  			fmt.Println("Monthly spend cap reached:", apierr.Message)
  		case apierr.StatusCode == http.StatusTooManyRequests:
  			// One HTTP status: any other 429
  			fmt.Println("Rate limited. Request ID:", apierr.RequestID)
  		default:
  			// Every other error response
  			fmt.Println(apierr.StatusCode)        // HTTP status
  			fmt.Println(apierr.Type())            // error.type
  			fmt.Println(apierr.Message)           // error.message
  			fmt.Println(apierr.ErrorCode())       // error.details.error_code if any
  			fmt.Println(apierr.Details.RawJSON()) // error.details if any
  			fmt.Println(apierr.RequestID)         // request_id
  		}
  	} else if err != nil {
  		// Any other error, such as a network failure or a timeout
  		fmt.Println("Connection failed")
  	}
  }
  ```

  ```java Java
  import com.anthropic.client.AnthropicClient;
  import com.anthropic.client.okhttp.AnthropicOkHttpClient;
  import com.anthropic.errors.AnthropicIoException;
  import com.anthropic.errors.AnthropicServiceException;
  import com.anthropic.errors.RateLimitException;
  import com.anthropic.models.EnforcedSpendLimitReachedException;
  import com.anthropic.models.messages.MessageCreateParams;
  import com.anthropic.models.messages.Model;

  void main() {
      AnthropicClient client = AnthropicOkHttpClient.fromEnv();

      MessageCreateParams params = MessageCreateParams.builder()
          .model(Model.CLAUDE_OPUS_5_6)
          .maxTokens(1024L)
          .addUserMessage("Hello, Claude")
          .build();

      try {
          client.messages().create(params);
      } catch (EnforcedSpendLimitReachedException e) {
          // One error code: enforced_spend_limit_reached
          IO.println("Monthly spend cap reached: " + e.apiMessage().orElse(""));
      } catch (RateLimitException e) {
          // One HTTP status: any other 429
          IO.println("Rate limited. Request ID: " + e.requestId().orElse(""));
      } catch (AnthropicIoException e) {
          // An error with no response, such as a network failure or a timeout
          IO.println("Connection failed");
      } catch (AnthropicServiceException e) {
          // Every other error response
          IO.println(e.statusCode()); // HTTP status
          IO.println(e.type().orElse(null)); // error.type
          IO.println(e.apiMessage().orElse(null)); // error.message
          IO.println(e.errorCode().orElse(null)); // error.details.error_code if any
          IO.println(e.errorDetails().orElse(null)); // error.details if any
          IO.println(e.requestId().orElse(null)); // request_id
      }
  }
  ```

  ```php PHP
  use Anthropic\Client;
  use Anthropic\Core\Exceptions\APIConnectionException;
  use Anthropic\Core\Exceptions\APIStatusException;
  use Anthropic\Core\Exceptions\RateLimitException;
  use Anthropic\EnforcedSpendLimitReachedException;
  use Anthropic\Messages\Model;

  $client = new Client();

  try {
      $client->messages->create(
          model: Model::CLAUDE_OPUS_5_6,
          maxTokens: 1024,
          messages: [['role' => 'user', 'content' => 'Hello, Claude']],
      );
  } catch (EnforcedSpendLimitReachedException $e) {
      // One error code: enforced_spend_limit_reached
      echo 'Monthly spend cap reached: ', $e->getAPIMessage(), PHP_EOL;
  } catch (RateLimitException $e) {
      // One HTTP status: any other 429
      echo 'Rate limited. Request ID: ', $e->getRequestID(), PHP_EOL;
  } catch (APIConnectionException) {
      // An error with no response, such as a network failure or a timeout
      echo 'Connection failed', PHP_EOL;
  } catch (APIStatusException $e) {
      // Every other error response
      echo $e->status, PHP_EOL; // HTTP status
      echo $e->getType(), PHP_EOL; // error.type
      echo $e->getAPIMessage(), PHP_EOL; // error.message
      echo $e->getErrorCode(), PHP_EOL; // error.details.error_code if any
      echo json_encode($e->getDetails()), PHP_EOL; // error.details if any
      echo $e->getRequestID(), PHP_EOL; // request_id
  }
  ```

  ```ruby Ruby
  require "anthropic"

  client = Anthropic::Client.new

  begin
    client.messages.create(
      model: Anthropic::Model::CLAUDE_OPUS_5_6,
      max_tokens: 1024,
      messages: [{ role: "user", content: "Hello, Claude" }]
    )
  rescue Anthropic::EnforcedSpendLimitReachedError => e
    # One error code: enforced_spend_limit_reached
    puts "Monthly spend cap reached: #{e.api_message}"
  rescue Anthropic::Errors::RateLimitError => e
    # One HTTP status: any other 429
    puts "Rate limited. Request ID: #{e.request_id}"
  rescue Anthropic::Errors::APIConnectionError
    # An error with no response, such as a network failure or a timeout
    puts "Connection failed"
  rescue Anthropic::Errors::APIStatusError => e
    # Every other error response
    puts e.status # HTTP status
    puts e.type # error.type as a symbol
    puts e.api_message # error.message
    puts e.error_code # error.details.error_code as a symbol if any
    puts e.details # error.details if any
    puts e.request_id # request_id
  end
  ```

  ```rust Rust
  use anthropic::{
      ApiErrorKind, CallError, Client,
      error::ErrorCode,
      types::messages::{MessageCreateParams, MessageParam, Model},
  };

  #[tokio::main]
  async fn main() -> anthropic::Result<()> {
      let client = Client::from_env()?;

      let question = MessageParam::user("Hello, Claude");
      let params = MessageCreateParams::builder()
          .model(Model::ClaudeOpus5_6)
          .max_tokens(1024)
          .messages([question])
          .build();
      match client.messages().create(params).await {
          Ok(_) => {}
          Err(CallError::Api(error))
              if error.error_code() == Some(&ErrorCode::EnforcedSpendLimitReached) =>
          {
              // One error code: enforced_spend_limit_reached
              let message = error.message().unwrap_or_default();
              println!("Monthly spend cap reached: {message}");
          }
          Err(CallError::Api(error)) if error.kind() == ApiErrorKind::RateLimit => {
              // One HTTP status: any other 429
              let request_id = error.request_id().unwrap_or_default();
              println!("Rate limited. Request ID: {request_id}");
          }
          Err(CallError::Connection(_) | CallError::Timeout(_)) => {
              // An error with no response, such as a network failure or a timeout
              println!("Connection failed");
          }
          Err(CallError::Api(error)) => {
              // Every other error response
              println!("{}", error.status()); // HTTP status
              let error_type = error.error_type().map_or("none", |kind| kind.as_str());
              println!("{error_type}"); // error.type
              println!("{}", error.message().unwrap_or("none")); // error.message
              let error_code = error.error_code().map_or("none", |code| code.as_str());
              println!("{error_code}"); // error.details.error_code if any
              println!("{:?}", error.details()); // error.details if any
              println!("{}", error.request_id().unwrap_or("none")); // request_id
          }
          Err(error) => return Err(error.into()),
      }
      Ok(())
  }
  ```
</CodeGroup>

An error reaches your code only after any retries that the SDK makes have also failed (see [Retries](https://platform.claude.com/docs/en/api/errors#retries)). For what each status means, see [HTTP errors](https://platform.claude.com/docs/en/api/errors#http-errors).
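
This minimal sketch shows the effect of retries on when your handler runs. It doesn't use the SDK: `RetryableError`, `call_with_retries`, and the limit of two retries are hypothetical, and the sketch leaves out any delay between attempts.

```python
class RetryableError(Exception):
    """Hypothetical stand-in for an error that is worth retrying."""


def call_with_retries(send, max_retries):
    """Hypothetical retry loop, not the SDK's own logic."""
    for attempt in range(max_retries + 1):
        try:
            return send()
        except RetryableError:
            if attempt == max_retries:
                raise  # No retries left, so the caller sees the error


attempts = []


def always_fails():
    """Record the attempt, then fail."""
    attempts.append("attempt")
    raise RetryableError("try again")


try:
    call_with_retries(always_fails, max_retries=2)  # Assumed retry limit
except RetryableError:
    print(f"Caught after {len(attempts)} attempts")  # Caught after 3 attempts
```

If you wrap a call that already retries in a retry loop of your own, the attempt counts multiply.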

Put narrow cases before broad ones, because only the first matching branch runs. For example, the Messages API returns `enforced_spend_limit_reached`, the code for the [monthly spend cap](https://platform.claude.com/docs/en/api/rate-limits#reaching-your-spend-cap), with a 429 status. If the 429 branch came first, it would catch that code too.
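
This minimal sketch shows how branch order changes the result. The two classes are local stand-ins for the SDK classes of the same name, and the sketch assumes that the spend cap class is a subclass of the 429 class. The `narrow_first` and `broad_first` functions are hypothetical.

```python
class RateLimitError(Exception):
    """Stand-in for the SDK class for any 429."""


class EnforcedSpendLimitReachedError(RateLimitError):
    """Stand-in. Assumption: this class is a subclass of the 429 class."""


def narrow_first(error):
    """Hypothetical handler with the error code branch first."""
    try:
        raise error
    except EnforcedSpendLimitReachedError:
        return "spend cap"
    except RateLimitError:
        return "rate limit"


def broad_first(error):
    """Hypothetical handler with the 429 branch first."""
    try:
        raise error
    except RateLimitError:
        return "rate limit"
    except EnforcedSpendLimitReachedError:
        return "spend cap"  # Never runs: the 429 branch already matched


print(narrow_first(EnforcedSpendLimitReachedError()))  # spend cap
print(broad_first(EnforcedSpendLimitReachedError()))  # rate limit
```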

To handle another case, such as a 404, see [SDK error types](https://platform.claude.com/docs/en/api/errors#sdk-error-types).
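
One option is to check the status in the branch for every other error response. This minimal sketch does so for a 404. `APIStatusError` is a local stand-in for the SDK class, and `call_or_report`, `missing_resource`, and the request ID are hypothetical.

```python
class APIStatusError(Exception):
    """Stand-in for the SDK class, with only the fields that this sketch reads."""

    def __init__(self, status_code, request_id):
        super().__init__(f"HTTP {status_code}")
        self.status_code = status_code
        self.request_id = request_id


def call_or_report(call):
    """Hypothetical wrapper: report a 404 and re-raise any other status."""
    try:
        return call()
    except APIStatusError as e:
        if e.status_code == 404:
            return f"Not found. Request ID: {e.request_id}"
        raise


def missing_resource():
    """Hypothetical request that fails with a 404."""
    raise APIStatusError(404, "req_example")  # Made-up request ID


print(call_or_report(missing_resource))  # Not found. Request ID: req_example
```

Re-raising the other statuses keeps unexpected errors visible to the caller.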

## Handle a specific error code

To handle another error code, add a branch for it to the example in [Catch errors by kind](https://platform.claude.com/docs/en/api/handle-errors#catch-errors-by-kind), before any broader branch.

Each code has its own class or constant named after it, such as `anthropic.EnforcedSpendLimitReachedError` (typescript: `Anthropic.EnforcedSpendLimitReachedError`; ruby: `Anthropic::EnforcedSpendLimitReachedError`; java: `com.anthropic.models.EnforcedSpendLimitReachedException`; php: `Anthropic\EnforcedSpendLimitReachedException`; csharp: `Anthropic.Models.AnthropicEnforcedSpendLimitReachedException`; go: `anthropic.ErrorCodeEnforcedSpendLimitReached`; rust: `ErrorCode::EnforcedSpendLimitReached`). Classes for other codes might be in other namespaces. A method’s doc comment lists the class or constant for each code that the method can return. To find a class’s namespace, search the SDK’s source for the class name.

For the full list of codes, see [`ErrorDetails`](https://platform.claude.com/docs/en/api/$shared#error_details) in the API reference.
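
The code is the value of `error.details.error_code`, which might be missing. This minimal sketch reads it from an error body and falls back to `error.type`. The body shape follows the field names in the comments of the first example, the sample values are made up, and `describe_error` is hypothetical.

```python
import json


def describe_error(body):
    """Hypothetical helper: name an error by its code, or else by its type."""
    error = json.loads(body)["error"]
    details = error.get("details") or {}  # error.details is optional
    code = details.get("error_code")  # None if the error has no code
    if code == "enforced_spend_limit_reached":
        return "spend cap"
    return code or error["type"]


# Made-up sample bodies, with only the fields that this sketch reads
with_code = json.dumps(
    {
        "error": {
            "type": "rate_limit_error",
            "details": {"error_code": "enforced_spend_limit_reached"},
        }
    }
)
without_code = json.dumps({"error": {"type": "rate_limit_error"}})

print(describe_error(with_code))  # spend cap
print(describe_error(without_code))  # rate_limit_error
```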

## Handle an error in a stream

After a stream starts, the API has already returned a 200 status, so it sends any later error as an [error event](https://platform.claude.com/docs/en/build-with-claude/streaming#error-events). The SDK doesn’t retry the request.

Every error event reaches you as `APIStatusError` (typescript: `APIError`; csharp: `AnthropicSseException`; java: `SseException`; php: `APIStatusException`; go: `*anthropic.Error`; rust: `StreamError::Event`). Its HTTP status is either the stream’s 200 or missing, so a branch for one status or for one code’s class doesn’t catch it. Instead, compare its `error.type` with one of the types in [HTTP errors](https://platform.claude.com/docs/en/api/errors#http-errors):

<CodeGroup exclude="shell:cURL, shell:CLI">
  ```python Python
  import anthropic

  client = anthropic.Anthropic()

  try:
      with client.messages.stream(
          model="claude-opus-5-6",
          max_tokens=1024,
          messages=[{"role": "user", "content": "Hello, Claude"}],
      ) as stream:
          for text in stream.text_stream:
              print(text, end="", flush=True)
  except anthropic.APIStatusError as e:
      if e.type == "overloaded_error":
          # One error.type: overloaded_error
          print("\nOverloaded:", e.api_message)
      else:
          raise
  ```

  ```typescript TypeScript
  import Anthropic from "@anthropic-ai/sdk";

  const client = new Anthropic();

  try {
    await client.messages
      .stream({
        model: "claude-opus-5-6",
        max_tokens: 1024,
        messages: [{ role: "user", content: "Hello, Claude" }]
      })
      .on("text", (text) => {
        process.stdout.write(text);
      })
      .finalMessage();
  } catch (err) {
    if (err instanceof Anthropic.APIError && err.type === "overloaded_error") {
      // One error.type: overloaded_error
      console.log("\nOverloaded:", err.apiMessage);
    } else {
      throw err;
    }
  }
  ```

  ```csharp C#
  using Anthropic;
  using Anthropic.Exceptions;
  using Anthropic.Models.Messages;

  AnthropicClient client = new();

  var parameters = new MessageCreateParams
  {
      Model = Model.ClaudeOpus5_6,
      MaxTokens = 1024,
      Messages = [new UserMessageParam { Content = "Hello, Claude" }]
  };

  try
  {
      await foreach (var streamEvent in client.Messages.CreateStreaming(parameters))
      {
          if (
              streamEvent.TryPickContentBlockDelta(out var deltaEvent)
              && deltaEvent.Delta.TryPickText(out var textDelta)
          )
          {
              Console.Write(textDelta.Text);
          }
      }
  }
  // The base class of AnthropicSseException (error events)
  // and AnthropicApiException (error responses)
  catch (AnthropicServiceException e) when (e.Type?.Raw() == "overloaded_error")
  {
      // One error.type: overloaded_error
      Console.WriteLine($"\nOverloaded: {e.ApiMessage}");
  }
  ```

  ```go Go
  package main

  import (
  	"context"
  	"errors"
  	"fmt"
  	"log"

  	"github.com/anthropics/anthropic-sdk-go/v2"
  )

  func main() {
  	client := anthropic.NewClient()

  	stream := client.Messages.NewStreaming(context.TODO(), anthropic.MessageNewParams{
  		Model:     anthropic.ModelClaudeOpus5_6,
  		MaxTokens: 1024,
  		Messages: []anthropic.MessageParam{
  			anthropic.NewUserMessage(anthropic.NewTextBlock("Hello, Claude")),
  		},
  	})

  	for stream.Next() {
  		event := stream.Current()
  		switch eventVariant := event.AsAny().(type) {
  		case anthropic.ContentBlockDeltaEvent:
  			switch deltaVariant := eventVariant.Delta.AsAny().(type) {
  			case anthropic.TextDelta:
  				fmt.Print(deltaVariant.Text)
  			}
  		}
  	}

  	err := stream.Err()
  	var apierr *anthropic.Error
  	if errors.As(err, &apierr) && apierr.Type() == anthropic.ErrorTypeOverloadedError {
  		// One error.type: overloaded_error
  		fmt.Println("\nOverloaded:", apierr.Message)
  	} else if err != nil {
  		log.Fatal(err)
  	}
  }
  ```

  ```java Java
  import com.anthropic.client.AnthropicClient;
  import com.anthropic.client.okhttp.AnthropicOkHttpClient;
  import com.anthropic.errors.AnthropicServiceException;
  import com.anthropic.models.ErrorType;
  import com.anthropic.models.messages.MessageCreateParams;
  import com.anthropic.models.messages.Model;

  void main() {
      AnthropicClient client = AnthropicOkHttpClient.fromEnv();

      MessageCreateParams params = MessageCreateParams.builder()
          .model(Model.CLAUDE_OPUS_5_6)
          .maxTokens(1024L)
          .addUserMessage("Hello, Claude")
          .build();

      try (var streamResponse = client.messages().createStreaming(params)) {
          streamResponse.stream().forEach(event -> {
              event.contentBlockDelta().ifPresent(deltaEvent ->
                  deltaEvent.delta().text().ifPresent(textDelta ->
                      IO.print(textDelta.text())
                  )
              );
          });
      } catch (AnthropicServiceException e) {
          // Catches error events (SseException) and error responses
          if (ErrorType.OVERLOADED_ERROR.equals(e.type().orElse(null))) {
              // One error.type: overloaded_error
              IO.println("\nOverloaded: " + e.apiMessage().orElse(""));
          } else {
              throw e;
          }
      }
  }
  ```

  ```php PHP
  use Anthropic\Client;
  use Anthropic\Core\Exceptions\APIStatusException;
  use Anthropic\Messages\Model;
  use Anthropic\Messages\RawContentBlockDeltaEvent;
  use Anthropic\Messages\TextDelta;

  $client = new Client();

  try {
      $stream = $client->messages->createStream(
          model: Model::CLAUDE_OPUS_5_6,
          maxTokens: 1024,
          messages: [['role' => 'user', 'content' => 'Hello, Claude']],
      );

      foreach ($stream as $event) {
          if (
              $event instanceof RawContentBlockDeltaEvent
              && $event->delta instanceof TextDelta
          ) {
              echo $event->delta->text;
          }
      }
  } catch (APIStatusException $e) {
      if ($e->getType() === 'overloaded_error') {
          // One error.type: overloaded_error
          echo PHP_EOL, 'Overloaded: ', $e->getAPIMessage(), PHP_EOL;
      } else {
          throw $e;
      }
  }
  ```

  ```ruby Ruby
  require "anthropic"

  client = Anthropic::Client.new

  begin
    stream = client.messages.stream(
      model: Anthropic::Model::CLAUDE_OPUS_5_6,
      max_tokens: 1024,
      messages: [{ role: "user", content: "Hello, Claude" }]
    )

    stream.text.each { |text| print(text) }
  rescue Anthropic::Errors::APIStatusError => e
    if e.type == :overloaded_error
      # One error.type: overloaded_error
      puts "\nOverloaded: #{e.api_message}"
    else
      raise
    end
  end
  ```

  ```rust Rust
  use std::io::{Write, stdout};

  use anthropic::{
      Client, ErrorType, StreamError,
      types::messages::{MessageCreateParams, MessageParam, Model},
  };

  #[tokio::main]
  async fn main() -> anthropic::Result<()> {
      let client = Client::from_env()?;

      let question = MessageParam::user("Hello, Claude");
      let params = MessageCreateParams::builder()
          .model(Model::ClaudeOpus5_6)
          .max_tokens(1024)
          .messages([question])
          .build();
      let mut stream = client.messages().create_stream(params).await?;
      while let Some(event) = stream.try_next().await.transpose() {
          match event {
              Ok(event) => {
                  if let Some(text) = event.text_delta() {
                      print!("{text}");
                      stdout().flush()?;
                  }
              }
              Err(StreamError::Event(error))
                  if error.error_type() == Some(&ErrorType::Overloaded) =>
              {
                  // One error.type: overloaded_error
                  println!("\nOverloaded: {}", error.message().unwrap_or_default());
                  break;
              }
              Err(error) => return Err(error.into()),
          }
      }
      Ok(())
  }
  ```
</CodeGroup>
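
This minimal sketch shows why a branch for one status misses an error event. The two classes are local stand-ins for the SDK classes of the same name, `fake_stream` and `which_branch` are hypothetical, and `rate_limit_error` is only an example type.

```python
class APIStatusError(Exception):
    """Stand-in for the SDK class, with only a status and an error.type."""

    def __init__(self, status_code, error_type):
        super().__init__(error_type)
        self.status_code = status_code
        self.type = error_type


class RateLimitError(APIStatusError):
    """Stand-in for the class raised for a 429 response."""


def fake_stream():
    """Hypothetical stream: one chunk of text, then an error event."""
    yield "Hello"
    raise APIStatusError(200, "rate_limit_error")  # The stream's 200, base class


def which_branch(stream):
    """Hypothetical helper: read the stream and name the branch that ran."""
    try:
        for _text in stream:
            pass
    except RateLimitError:
        return "status branch"
    except APIStatusError as e:
        if e.type == "rate_limit_error":
            return "type branch"
        raise
    return "no error"


print(which_branch(fake_stream()))  # type branch
```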

An error event can also have an [error code](https://platform.claude.com/docs/en/api/errors#error-codes). Read it from `error_code` (typescript: `errorCode`; csharp: `ErrorCode`; java: `errorCode().orElse(null)`; php: `getErrorCode()`; go: `ErrorCode()`; rust: `error_code()`) and compare it with the code that you want to handle, such as `"enforced_spend_limit_reached"` (ruby: `:enforced_spend_limit_reached`; go: `anthropic.ErrorCodeEnforcedSpendLimitReached`; rust: `ErrorCode::EnforcedSpendLimitReached`).
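
A code is narrower than a type, so this minimal sketch checks the code first. `APIStatusError` is a local stand-in for the SDK class, `handle_error_event` is hypothetical, and the sample events are made up.

```python
class APIStatusError(Exception):
    """Stand-in for the SDK class, with only the fields that this sketch reads."""

    def __init__(self, error_type, error_code=None):
        super().__init__(error_type)
        self.type = error_type  # error.type
        self.error_code = error_code  # error.details.error_code if any


def handle_error_event(e):
    """Hypothetical handler: check the code, then the type, else re-raise."""
    if e.error_code == "enforced_spend_limit_reached":
        return "Monthly spend cap reached"
    if e.type == "overloaded_error":
        return "Overloaded"
    raise e


# Made-up error events
spend_cap = APIStatusError("rate_limit_error", "enforced_spend_limit_reached")
overloaded = APIStatusError("overloaded_error")

print(handle_error_event(spend_cap))  # Monthly spend cap reached
print(handle_error_event(overloaded))  # Overloaded
```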

A stream can fail in two other ways:

* **The request fails before the stream starts:** You get the errors in [Catch errors by kind](https://platform.claude.com/docs/en/api/handle-errors#catch-errors-by-kind).
* **The connection drops mid-stream:** No error event arrives, and the connection branch in [Catch errors by kind](https://platform.claude.com/docs/en/api/handle-errors#catch-errors-by-kind) might not catch the error. To find the error type to catch, see [SDK error types](https://platform.claude.com/docs/en/api/errors#sdk-error-types).
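
This minimal sketch tells the three failures apart and keeps the text received so far. `APIStatusError` is a local stand-in for the SDK class, Python's built-in `ConnectionError` stands in for whatever error a dropped connection raises in your SDK, and the functions are hypothetical. The sketch assumes that the request is sent when `open_stream()` is called.

```python
class APIStatusError(Exception):
    """Stand-in for the SDK class."""


def read_stream(open_stream):
    """Hypothetical helper: return the outcome and the text received so far."""
    try:
        stream = open_stream()  # Assumption: this call sends the request
    except APIStatusError:
        return "request failed", ""

    chunks = []
    try:
        for text in stream:
            chunks.append(text)
    except APIStatusError:
        return "error event", "".join(chunks)
    except ConnectionError:  # Assumption: stands in for a dropped connection
        return "connection dropped", "".join(chunks)
    return "complete", "".join(chunks)


def rejected():
    """Hypothetical request that fails before the stream starts."""
    raise APIStatusError("rejected")


def dropped():
    """Hypothetical stream whose connection drops after one chunk."""
    yield "Hello"
    raise ConnectionError("connection reset")


print(read_stream(rejected))  # ('request failed', '')
print(read_stream(dropped))  # ('connection dropped', 'Hello')
```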

To continue the response after a stream fails, see [Error recovery](https://platform.claude.com/docs/en/build-with-claude/streaming#error-recovery).
