---
title: API versions
url: https://platform.claude.com/docs/en/api/versioning
description: "When making API requests, you must send an `anthropic-version` request header. For example, `anthropic-version: 2026-10-21`. If you are using the [client SDK](https://platform.claude.com/docs/en/cli-sdks-libraries/overview), it sets this header for you."
---

For any given API version, Anthropic preserves:

* Existing input parameters
* Existing output parameters

However, Anthropic may do the following:

* Add new optional inputs
* Add new values to the output
* Change conditions for specific error types
* Add new variants to enum-like output values (for example, streaming event types)

In general, if you use the API as documented in this reference, Anthropic will not break your integration.
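
Because new enum-like variants and output values can appear within a version, a client is usually safer ignoring what it does not recognize than failing on it. The following minimal sketch applies that idea to parsed streaming events. The `content_block_delta`, `text_delta`, and `error` event shapes are assumptions not defined on this page, and `collect_text` and `future_event` are hypothetical names.

```python
def collect_text(events: list[dict]) -> str:
    """Join the text from parsed streaming events (hypothetical helper)."""
    parts = []
    for event in events:
        kind = event.get("type")
        if kind == "error":
            # Assumed shape: surface errors instead of dropping them.
            raise RuntimeError(event.get("error"))
        if kind == "content_block_delta":
            # Assumed shape: read only the needed keys, so extra keys are harmless.
            delta = event.get("delta", {})
            if delta.get("type") == "text_delta":
                parts.append(delta["text"])
        # Any other event type, including one added later, is skipped.
    return "".join(parts)


events = [
    {"type": "content_block_delta", "delta": {"type": "text_delta", "text": "Hello"}},
    {"type": "future_event"},  # Hypothetical variant added after this code was written.
    {"type": "content_block_delta", "delta": {"type": "text_delta", "text": " there"}},
]
print(collect_text(events))  # prints "Hello there"
```

An exhaustive match that raises on unknown types would break on `future_event`, even though adding that variant is allowed within a version.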

## Version history

Anthropic recommends using the latest API version whenever possible.
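
If you call the API without the client SDK, you select a version by setting the `anthropic-version` header yourself. This minimal sketch builds a request without sending it. The endpoint URL, the `x-api-key` header, and the request body fields are assumptions not stated on this page, and `build_request`, the key, and the model name are hypothetical placeholders.

```python
import json
import urllib.request

# Keeping the version in one constant makes an upgrade a deliberate, one-line change.
API_VERSION = "2026-10-21"


def build_request(api_key: str, body: dict) -> urllib.request.Request:
    """Build, but do not send, a versioned POST request (hypothetical helper)."""
    return urllib.request.Request(
        "https://api.anthropic.com/v1/messages",  # Assumed endpoint.
        data=json.dumps(body).encode("utf-8"),
        headers={
            "anthropic-version": API_VERSION,
            "x-api-key": api_key,  # Assumed authentication header.
            "content-type": "application/json",
        },
        method="POST",
    )


request = build_request(
    "YOUR_API_KEY",  # Placeholder.
    {
        "model": "MODEL_NAME",  # Placeholder; the body fields are assumed.
        "max_tokens": 256,
        "messages": [{"role": "user", "content": "Hello"}],
    },
)
```

With a real key and model name, `urllib.request.urlopen(request)` would send it.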

* `2026-10-21`

  * [Migrating to API version 2026-10-21](https://platform.claude.com/docs/en/api/migration-2026-10-21) shows how to upgrade.

  * Available on the Claude API, [Claude Platform on AWS](https://platform.claude.com/docs/en/build-with-claude/claude-platform-on-aws), [Claude Models on Google Cloud (Anthropic managed)](https://platform.claude.com/docs/en/build-with-claude/claude-models-on-google-cloud/anthropic-managed), [Claude Models on Google Cloud (Google managed)](https://platform.claude.com/docs/en/build-with-claude/claude-models-on-google-cloud/google-managed), and [Microsoft Foundry](https://platform.claude.com/docs/en/build-with-claude/claude-in-microsoft-foundry). On Amazon Bedrock, this version is available for Claude 4.7 and later models. For earlier Claude models on Bedrock, [keep the API version that you use today](https://platform.claude.com/docs/en/api/migration-2026-10-21#availability).

  * Messages API:

    * A request that places a `document` block directly in an `assistant` message returns a 400 error.
    * A request that places a `text` block with a non-empty `citations` array in a `user` message, either directly or inside a `search_result` block, returns a 400 error.
    * The `temperature`, `top_p`, and `top_k` request parameters are removed. A request that sends any of them returns a 400 error on every model.

  * Admin API:

    * [RBAC groups](https://platform.claude.com/docs/en/api/beta/organization/rbac_groups/list) no longer return `roles`. Use `role_ids` instead.
    * [RBAC group members](https://platform.claude.com/docs/en/api/beta/organization/rbac_groups/members/list), and the response to removing one, no longer return `group_id`. Use `rbac_group_id` instead.
    * [RBAC roles](https://platform.claude.com/docs/en/api/beta/organization/rbac_roles/list) no longer return `name`. Use `display_name` instead.
    * [Organization](https://platform.claude.com/docs/en/api/organization/rate_limits/list) and [workspace](https://platform.claude.com/docs/en/api/organization/workspaces/rate_limits/list) rate-limit entries, and the response to [setting a workspace’s rate limits](https://platform.claude.com/docs/en/api/organization/workspaces/rate_limits/update), no longer return `group_type`. Use `group.type` instead.
    * [API keys](https://platform.claude.com/docs/en/api/organization/api_keys/list) no longer return `workspace_id`. Use `scope.workspace_id` instead. This field holds the ID of the key’s workspace, including when that is the default workspace. A key scoped to the organization has no `scope.workspace_id`.

  * Claude Enterprise Analytics API:

    * The per-user [usage](https://platform.claude.com/docs/en/api/beta/organization/analytics/user_usage_report/list) and [cost](https://platform.claude.com/docs/en/api/beta/organization/analytics/user_cost_report/list) reports no longer have `actor.email`. Use `actor.email_address` instead.
    * The [activity summaries](https://platform.claude.com/docs/en/api/beta/organization/analytics/summaries/list) response no longer has `summaries`. Use `data` instead.

* `2023-06-01`

  * New format for [streaming](https://platform.claude.com/docs/en/build-with-claude/streaming) server-sent events (SSE):

    * Completions are incremental. For example, `" Hello"`, `" my"`, `" name"`, `" is"`, `" Claude."` instead of `" Hello"`, `" Hello my"`, `" Hello my name"`, `" Hello my name is"`, `" Hello my name is Claude."`.
    * All events are [named events](https://developer.mozilla.org/en-US/Web/API/Server-sent%5Fevents/Using%5Fserver-sent%5Fevents#named%5Fevents), rather than [data-only events](https://developer.mozilla.org/en-US/Web/API/Server-sent%5Fevents/Using%5Fserver-sent%5Fevents#data-only%5Fmessages).
    * The unnecessary `data: [DONE]` event is removed.

  * Removed the legacy `exception` and `truncated` values from responses.

* `2023-01-01`: Initial release.
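
The three Messages API changes in `2026-10-21` can be checked locally before a request is sent. This is a minimal sketch, assuming that a message's `content` is a string or a list of blocks and that a `search_result` block keeps its nested blocks in its own `content` list. `find_400_causes` is a hypothetical helper that covers only these three rules, not full request validation.

```python
REMOVED_PARAMS = ("temperature", "top_p", "top_k")


def has_citations(block: dict) -> bool:
    """Return True for a text block whose citations array is non-empty."""
    return block.get("type") == "text" and bool(block.get("citations"))


def find_400_causes(body: dict) -> list[str]:
    """List the 2026-10-21 rules that a request body breaks (hypothetical helper)."""
    problems = [f"removed parameter: {name}" for name in REMOVED_PARAMS if name in body]
    for index, message in enumerate(body.get("messages", [])):
        content = message.get("content")
        if not isinstance(content, list):
            continue  # Assumed: plain string content has no blocks to inspect.
        for block in content:
            if message["role"] == "assistant" and block.get("type") == "document":
                problems.append(f"message {index}: document block in assistant message")
            if message["role"] == "user":
                # Assumed: a search_result block nests its text blocks under "content".
                nested = block.get("content", []) if block.get("type") == "search_result" else []
                if has_citations(block) or any(has_citations(b) for b in nested):
                    problems.append(f"message {index}: citations in user message")
    return problems


body = {
    "temperature": 0.2,
    "messages": [
        {"role": "user", "content": "Summarize this."},
        {"role": "assistant", "content": [{"type": "document"}]},
    ],
}
for problem in find_400_causes(body):
    print(problem)
```

An empty `citations` array passes the check, because only a non-empty one triggers the error.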
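
The Admin API and Claude Enterprise Analytics API changes in `2026-10-21` each replace a removed field with a new one, so they fit in a single lookup table. In this minimal sketch, the field names come from the version history, while the resource labels, the `read_replacement` helper, and the sample values are hypothetical. It assumes that a dotted name such as `scope.workspace_id` refers to a nested JSON object.

```python
# (hypothetical resource label, removed field) -> replacement field in 2026-10-21
REPLACEMENTS = {
    ("rbac_group", "roles"): "role_ids",
    ("rbac_group_member", "group_id"): "rbac_group_id",
    ("rbac_role", "name"): "display_name",
    ("rate_limit", "group_type"): "group.type",
    ("api_key", "workspace_id"): "scope.workspace_id",
    ("user_report", "actor.email"): "actor.email_address",
    ("activity_summaries", "summaries"): "data",
}


def read_replacement(resource: str, removed_field: str, payload: dict):
    """Read the replacement for a removed field, or None if it is absent."""
    value = payload
    # Assumed: each dot steps into a nested JSON object.
    for key in REPLACEMENTS[(resource, removed_field)].split("."):
        if not isinstance(value, dict) or key not in value:
            return None
        value = value[key]
    return value


workspace_key = {"scope": {"workspace_id": "ws_example"}}  # Hypothetical ID.
organization_key = {"scope": {"type": "organization"}}  # Organization-scoped keys have no workspace_id.

print(read_replacement("api_key", "workspace_id", workspace_key))  # prints "ws_example"
print(read_replacement("api_key", "workspace_id", organization_key))  # prints "None"
```

For API keys, `None` corresponds to organization scope rather than the default workspace, because a key in the default workspace still carries that workspace’s ID.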
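
The streaming format introduced in `2023-06-01` changes how a client rebuilds the text: it dispatches on the event name and appends each fragment, rather than keeping only the latest cumulative value. This minimal sketch parses named events from a buffered string with `\n` line endings. The `sample_fragment` event name and `fragment` JSON field are placeholders rather than API names, and `parse_sse` is a hypothetical, simplified parser.

```python
import json
from itertools import accumulate


def parse_sse(raw: str):
    """Yield (event_name, data) pairs from buffered SSE text (hypothetical helper)."""
    for record in raw.split("\n\n"):  # A blank line ends each event.
        name, data = "message", []  # Data-only events default to the name "message".
        for line in record.split("\n"):
            field, _, value = line.partition(":")
            if value.startswith(" "):
                value = value[1:]  # SSE drops one space after the colon.
            if field == "event":
                name = value
            elif field == "data":
                data.append(value)
        if data:
            yield name, "\n".join(data)


fragments = [" Hello", " my", " name", " is", " Claude."]
# Placeholder sample data: a named "sample_fragment" event with a JSON "fragment" field.
raw = "".join(
    "event: sample_fragment\ndata: " + json.dumps({"fragment": f}) + "\n\n"
    for f in fragments
)

received = [
    json.loads(data)["fragment"] for name, data in parse_sse(raw) if name == "sample_fragment"
]
text = "".join(received)  # Incremental format: concatenate every fragment.
cumulative = list(accumulate(received))  # The running totals sent by the earlier format.
print(text == cumulative[-1])  # prints "True"
```

A client written for the earlier format that keeps only the last value would end up with just `" Claude."`.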