---
title: IAM actions for Claude Platform on AWS
url: https://platform.claude.com/docs/en/api/claude-platform-on-aws-iam-actions
description: IAM action reference for controlling access to Claude Platform on AWS through AWS policies.
---

Claude Platform on AWS uses AWS IAM for access control. Every API route maps to an IAM action in the `aws-external-anthropic` namespace. This page lists all actions, the routes each action authorizes, and the managed policies available for common access patterns. For platform setup and authentication, see [Claude Platform on AWS](https://platform.claude.com/docs/en/build-with-claude/claude-platform-on-aws).

## Service details

| Attribute | Value |
| ----- | ----- |
| **IAM service prefix** | `aws-external-anthropic` |
| **Resource types** | `workspace` |

Workspace ARN format:

```text wrap
arn:aws:aws-external-anthropic:{region}:{account-id}:workspace/{workspace-id}
```

The ARN region is always populated and matches the region the workspace is bound to. The resource segment is the tagged workspace ID (`wrkspc_...`), the same value you pass in the `anthropic-workspace-id` header.
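
The following sketch fills in the ARN format and uses it as the `Resource` of an inference-only policy. The `workspace_arn` helper is hypothetical, and the region, account ID, and workspace ID are placeholders. It assumes the inference actions can be scoped to a workspace ARN, because this page does not list them as account-scoped.

```python
import json


def workspace_arn(region: str, account_id: str, workspace_id: str) -> str:
    """Hypothetical helper: fill in the workspace ARN format."""
    return (
        f"arn:aws:aws-external-anthropic:{region}:{account_id}"
        f":workspace/{workspace_id}"
    )


# Placeholder values: replace them with your own.
WORKSPACE_ID = "wrkspc_example"
arn = workspace_arn("us-east-1", "111122223333", WORKSPACE_ID)

# The same workspace ID goes in the request header.
headers = {"anthropic-workspace-id": WORKSPACE_ID}

# Assumption: these two actions accept a workspace ARN as Resource.
policy = {
    "Version": "2012-10-17",
    "Statement": [
        {
            "Effect": "Allow",
            "Action": [
                "aws-external-anthropic:CreateInference",
                "aws-external-anthropic:CountTokens",
            ],
            "Resource": arn,
        }
    ],
}
print(json.dumps(policy, indent=2))
```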

## Actions

Actions follow the AWS `VerbNoun` naming convention. The `Get` and `List` verbs are reserved for reads, so the `Get*` and `List*` wildcards grant read-only access.
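
As a rough local check, the following sketch shows which of a few sample actions these two wildcards select. The `matches` helper is hypothetical. It approximates IAM’s case-insensitive `*` matching with Python’s `fnmatch` module and is not the IAM evaluator.

```python
from fnmatch import fnmatchcase


def matches(pattern: str, action: str) -> bool:
    """Hypothetical helper: approximate IAM's case-insensitive wildcard match."""
    return fnmatchcase(action.lower(), pattern.lower())


# A sample of the actions on this page, not the full list.
ACTIONS = [
    "CreateInference",
    "GetModel",
    "ListModels",
    "GetFile",
    "DeleteFile",
    "ArchiveAgent",
    "RevealAccountComplianceReviewItem",
]

selected = [a for a in ACTIONS if matches("Get*", a) or matches("List*", a)]
print(selected)  # ['GetModel', 'ListModels', 'GetFile']
```

The boundary runs one way. The wildcards select no write actions, but they also skip some reads, such as `RevealAccountComplianceReviewItem`.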

### Inference

| Action | Routes authorized |
| ----- | ----- |
| `CreateInference` | `POST /v1/messages` |
| `CountTokens` | `POST /v1/messages/count_tokens` |

### Batch processing

| Action | Routes authorized |
| ----- | ----- |
| `CreateBatchInference` | `POST /v1/messages/batches` |
| `GetBatchInference` | `GET /v1/messages/batches/{id}`<br />`GET /v1/messages/batches/{id}/results` |
| `ListBatchInferences` | `GET /v1/messages/batches` |
| `CancelBatchInference` | `POST /v1/messages/batches/{id}/cancel` |
| `DeleteBatchInference` | `DELETE /v1/messages/batches/{id}` |

<Note>
  `GetBatchInference` authorizes both reading batch metadata and downloading batch results. The `AnthropicReadOnlyAccess`, `AnthropicInferenceAccess`, and `AnthropicLimitedAccess` policies’ `Get*` wildcards include this action.
</Note>
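
One way to keep a read-only principal away from batch results is an explicit `Deny`, which overrides any matching `Allow` in IAM. The following sketch models only that rule. The `is_allowed` helper is hypothetical and ignores resources, conditions, and other policy types.

```python
from fnmatch import fnmatchcase

statements = [
    {
        # Same read wildcards as the managed policies named above.
        "Effect": "Allow",
        "Action": ["aws-external-anthropic:Get*", "aws-external-anthropic:List*"],
        "Resource": "*",
    },
    {
        "Effect": "Deny",
        "Action": ["aws-external-anthropic:GetBatchInference"],
        "Resource": "*",
    },
]


def is_allowed(action: str) -> bool:
    """Hypothetical, simplified check: a matching Allow and no matching Deny."""
    effects = {
        s["Effect"]
        for s in statements
        if any(fnmatchcase(action.lower(), p.lower()) for p in s["Action"])
    }
    return "Allow" in effects and "Deny" not in effects


print(is_allowed("aws-external-anthropic:ListBatchInferences"))  # True
print(is_allowed("aws-external-anthropic:GetBatchInference"))  # False
```

Because one action covers both routes, this `Deny` also blocks `GET /v1/messages/batches/{id}`.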

### Models

| Action | Routes authorized |
| ----- | ----- |
| `GetModel` | `GET /v1/models/{id}` |
| `ListModels` | `GET /v1/models` |

### Files

| Action | Routes authorized |
| ----- | ----- |
| `CreateFile` | `POST /v1/files` |
| `GetFile` | `GET /v1/files/{id}`<br />`GET /v1/files/{id}/content` |
| `ListFiles` | `GET /v1/files` |
| `DeleteFile` | `DELETE /v1/files/{id}` |

<Note>
  `GetFile` authorizes both metadata and content download. A principal with read-only access can download file bytes, not just list files.
</Note>

### Skills

| Action | Routes authorized |
| ----- | ----- |
| `CreateSkill` | `POST /v1/skills` |
| `GetSkill` | `GET /v1/skills/{id}`<br />`GET /v1/skills/{id}/versions`<br />`GET /v1/skills/{id}/versions/{version}`<br />`GET /v1/skills/{id}/versions/{version}/content` |
| `ListSkills` | `GET /v1/skills` |
| `UpdateSkill` | `POST /v1/skills/{id}/versions`<br />`DELETE /v1/skills/{id}/versions/{version}` |
| `DeleteSkill` | `DELETE /v1/skills/{id}` |

<Note>
  `GetSkill` authorizes both skill metadata and skill-content download. A principal with read-only access can download skill bytes, not just list skills.
</Note>

<Note>
  Creating or deleting an individual skill version maps to `UpdateSkill`, not `CreateSkill` or `DeleteSkill`. A policy that denies `aws-external-anthropic:Delete*` still allows version deletion, and a policy that denies `aws-external-anthropic:Create*` still allows version creation. To block every write route under `/v1/skills`, deny `CreateSkill`, `UpdateSkill`, and `DeleteSkill`.
</Note>
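
The following sketch compares the two deny lists against the write routes in the table above. The `routes_not_denied` helper is hypothetical and approximates IAM wildcard matching with `fnmatch`.

```python
from fnmatch import fnmatchcase

# Write routes under /v1/skills and the action each one maps to.
SKILL_WRITES = {
    "POST /v1/skills": "CreateSkill",
    "POST /v1/skills/{id}/versions": "UpdateSkill",
    "DELETE /v1/skills/{id}/versions/{version}": "UpdateSkill",
    "DELETE /v1/skills/{id}": "DeleteSkill",
}


def routes_not_denied(deny_patterns):
    """Hypothetical helper: return routes whose action no deny pattern matches."""
    return [
        route
        for route, action in SKILL_WRITES.items()
        if not any(fnmatchcase(action.lower(), p.lower()) for p in deny_patterns)
    ]


# Wildcards leave both version routes undenied.
print(routes_not_denied(["Create*", "Delete*"]))
# Naming all three actions denies every write route.
print(routes_not_denied(["CreateSkill", "UpdateSkill", "DeleteSkill"]))  # []
```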

### Agents

| Action | Routes authorized |
| ----- | ----- |
| `CreateAgent` | `POST /v1/agents` |
| `GetAgent` | `GET /v1/agents/{id}`<br />`GET /v1/agents/{id}/versions` |
| `ListAgents` | `GET /v1/agents` |
| `UpdateAgent` | `POST /v1/agents/{id}` |
| `ArchiveAgent` | `POST /v1/agents/{id}/archive` |

<Note>
  Agents support only archive, not hard delete. A policy that denies `aws-external-anthropic:Delete*` does not block `ArchiveAgent`. To block every write route under `/v1/agents`, deny `CreateAgent`, `UpdateAgent`, and `ArchiveAgent`.
</Note>
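
A minimal sketch of that deny policy follows. The `Sid` is an arbitrary label, and `Resource: "*"` is an assumption that applies the deny to every workspace.

```python
import json

AGENT_WRITE_ACTIONS = ["CreateAgent", "UpdateAgent", "ArchiveAgent"]

policy = {
    "Version": "2012-10-17",
    "Statement": [
        {
            "Sid": "DenyAgentWrites",  # Arbitrary label.
            "Effect": "Deny",
            "Action": [f"aws-external-anthropic:{a}" for a in AGENT_WRITE_ACTIONS],
            "Resource": "*",  # Assumption: deny in every workspace.
        }
    ],
}
print(json.dumps(policy, indent=2))
```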

### Sessions

| Action | Routes authorized |
| ----- | ----- |
| `CreateSession` | `POST /v1/sessions` |
| `GetSession` | `GET /v1/sessions/{id}`<br />`GET /v1/sessions/{id}/events`<br />`GET /v1/sessions/{id}/events/stream`<br />`GET /v1/sessions/{id}/resources`<br />`GET /v1/sessions/{id}/resources/{id}`<br />`GET /v1/sessions/{id}/threads`<br />`GET /v1/sessions/{id}/threads/{id}`<br />`GET /v1/sessions/{id}/threads/{id}/events`<br />`GET /v1/sessions/{id}/threads/{id}/stream` |
| `ListSessions` | `GET /v1/sessions` |
| `UpdateSession` | `POST /v1/sessions/{id}`<br />`POST /v1/sessions/{id}/events`<br />`POST /v1/sessions/{id}/resources`<br />`POST /v1/sessions/{id}/resources/{id}`<br />`DELETE /v1/sessions/{id}/resources/{id}`<br />`POST /v1/sessions/{id}/threads/{id}/archive` |
| `ArchiveSession` | `POST /v1/sessions/{id}/archive` |
| `DeleteSession` | `DELETE /v1/sessions/{id}` |

<Note>
  `GetSession` authorizes reading session metadata, the event stream (conversation history), session resources, and [session threads](https://platform.claude.com/docs/en/managed-agents/session-threads), including each thread’s events. The `AnthropicReadOnlyAccess`, `AnthropicInferenceAccess`, and `AnthropicLimitedAccess` policies’ `Get*` wildcards include this action, and the `AnthropicSelfHostedEnvironmentAccess` policy grants it explicitly.
</Note>

<Note>
  Every route that writes to an existing session’s events, resources, or threads maps to `UpdateSession`, not `CreateSession`, `DeleteSession`, or `ArchiveSession`. A policy that denies `aws-external-anthropic:Create*`, `Delete*`, or `Archive*` still allows sending events, adding or deleting session resources, and archiving session threads. To block every write route under `/v1/sessions`, deny `CreateSession`, `UpdateSession`, `ArchiveSession`, and `DeleteSession`. A principal with `ProcessEnvironmentWork` can still [stop a session](https://platform.claude.com/docs/en/managed-agents/self-hosted-sandboxes-operations#stop-a-session-gracefully) that runs in a self-hosted environment.
</Note>
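
The following sketch builds a deny statement for session writes and can optionally close the self-hosted stop path. The `deny_session_writes` helper and its `block_worker_stop` parameter are hypothetical, and `Resource: "*"` is an assumption.

```python
def deny_session_writes(block_worker_stop: bool = False) -> dict:
    """Hypothetical helper: build a Deny statement for /v1/sessions writes."""
    actions = ["CreateSession", "UpdateSession", "ArchiveSession", "DeleteSession"]
    if block_worker_stop:
        # Also covers stopping a session through the environment work routes.
        actions.append("ProcessEnvironmentWork")
    return {
        "Effect": "Deny",
        "Action": [f"aws-external-anthropic:{a}" for a in actions],
        "Resource": "*",  # Assumption: deny in every workspace.
    }


print(deny_session_writes(block_worker_stop=True)["Action"])
```

Leave `block_worker_stop` off for principals that run self-hosted workers, because `ProcessEnvironmentWork` also authorizes polling for work.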

### Environments

| Action | Routes authorized |
| ----- | ----- |
| `CreateEnvironment` | `POST /v1/environments` |
| `GetEnvironment` | `GET /v1/environments/{id}`<br />`GET /v1/environments/{id}/work`<br />`GET /v1/environments/{id}/work/{work_id}`<br />`GET /v1/environments/{id}/work/stats` |
| `ListEnvironments` | `GET /v1/environments` |
| `UpdateEnvironment` | `POST /v1/environments/{id}` |
| `ArchiveEnvironment` | `POST /v1/environments/{id}/archive` |
| `DeleteEnvironment` | `DELETE /v1/environments/{id}` |
| `ProcessEnvironmentWork` | `GET /v1/environments/{id}/work/poll`<br />`POST /v1/environments/{id}/work/{work_id}`<br />`POST /v1/environments/{id}/work/{work_id}/ack`<br />`POST /v1/environments/{id}/work/{work_id}/heartbeat`<br />`POST /v1/environments/{id}/work/{work_id}/stop` |

<Note>
  A policy that denies `aws-external-anthropic:Delete*` does not block `ArchiveEnvironment`. `ProcessEnvironmentWork` is not matched by `Create*`, `Update*`, `Delete*`, or `Archive*` wildcards. To block every write route under `/v1/environments`, deny `CreateEnvironment`, `UpdateEnvironment`, `ArchiveEnvironment`, `DeleteEnvironment`, and `ProcessEnvironmentWork`.
</Note>

<Note>
  `ProcessEnvironmentWork` authorizes a [self-hosted sandbox](https://platform.claude.com/docs/en/managed-agents/self-hosted-sandboxes) worker to poll for environment work items, acknowledge them, send heartbeats, stop them, and post results. Grant it only to principals that run self-hosted environment workers. The `AnthropicSelfHostedEnvironmentAccess` managed policy includes this action.
</Note>
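
As a starting point for a custom worker role, the following sketch grants the six actions this page attributes to `AnthropicSelfHostedEnvironmentAccess`: `GetEnvironment`, `ProcessEnvironmentWork`, `GetSession`, `UpdateSession`, `GetSkill`, and `CallWithBearerToken`. Like the managed policies, it applies to `Resource: "*"`.

```python
import json

worker_policy = {
    "Version": "2012-10-17",
    "Statement": [
        {
            "Effect": "Allow",
            # The actions that the managed policy grants.
            "Action": [
                "aws-external-anthropic:GetEnvironment",
                "aws-external-anthropic:ProcessEnvironmentWork",
                "aws-external-anthropic:GetSession",
                "aws-external-anthropic:UpdateSession",
                "aws-external-anthropic:GetSkill",
                "aws-external-anthropic:CallWithBearerToken",
            ],
            "Resource": "*",
        }
    ],
}
print(json.dumps(worker_policy, indent=2))
```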

### Vaults

| Action | Routes authorized |
| ----- | ----- |
| `CreateVault` | `POST /v1/vaults` |
| `GetVault` | `GET /v1/vaults/{id}`<br />`GET /v1/vaults/{id}/credentials`<br />`GET /v1/vaults/{id}/credentials/{id}` |
| `ListVaults` | `GET /v1/vaults` |
| `UpdateVault` | `POST /v1/vaults/{id}`<br />`POST /v1/vaults/{id}/credentials`<br />`POST /v1/vaults/{id}/credentials/{id}`<br />`POST /v1/vaults/{id}/credentials/{id}/archive`<br />`DELETE /v1/vaults/{id}/credentials/{id}` |
| `ArchiveVault` | `POST /v1/vaults/{id}/archive` |
| `DeleteVault` | `DELETE /v1/vaults/{id}` |

<Note>
  Creating, updating, archiving, or deleting an individual vault credential maps to `UpdateVault`. Reading a credential maps to `GetVault`. Vault credential secrets are not exposed: secret fields are write-only and are never returned by `GetVault` (see [Authenticate with vaults](https://platform.claude.com/docs/en/managed-agents/vaults)). A policy that denies `aws-external-anthropic:Create*`, `Delete*`, or `Archive*` still allows creating, deleting, and archiving credentials. To block every write route under `/v1/vaults`, deny `CreateVault`, `UpdateVault`, `ArchiveVault`, and `DeleteVault`.
</Note>
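
For example, a principal that should inspect vaults without changing any credential could use a policy like the following sketch. The `Sid` values are arbitrary labels, and `Resource: "*"` is an assumption.

```python
import json

PREFIX = "aws-external-anthropic:"
VAULT_READS = ["GetVault", "ListVaults"]
# UpdateVault covers every credential write, including delete and archive.
VAULT_WRITES = ["CreateVault", "UpdateVault", "ArchiveVault", "DeleteVault"]

policy = {
    "Version": "2012-10-17",
    "Statement": [
        {
            "Sid": "ReadVaults",  # Arbitrary label.
            "Effect": "Allow",
            "Action": [PREFIX + a for a in VAULT_READS],
            "Resource": "*",  # Assumption: every workspace.
        },
        {
            "Sid": "DenyVaultWrites",  # Arbitrary label.
            "Effect": "Deny",
            "Action": [PREFIX + a for a in VAULT_WRITES],
            "Resource": "*",
        },
    ],
}
print(json.dumps(policy, indent=2))
```

The explicit `Deny` keeps the writes blocked even if another attached policy allows them.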

### Memory stores

| Action | Routes authorized |
| ----- | ----- |
| `CreateMemoryStore` | `POST /v1/memory_stores` |
| `GetMemoryStore` | `GET /v1/memory_stores/{id}`<br />`GET /v1/memory_stores/{id}/memories`<br />`GET /v1/memory_stores/{id}/memories/{id}`<br />`GET /v1/memory_stores/{id}/memory_versions`<br />`GET /v1/memory_stores/{id}/memory_versions/{id}` |
| `ListMemoryStores` | `GET /v1/memory_stores` |
| `UpdateMemoryStore` | `POST /v1/memory_stores/{id}`<br />`POST /v1/memory_stores/{id}/memories`<br />`POST /v1/memory_stores/{id}/memories/{id}`<br />`DELETE /v1/memory_stores/{id}/memories/{id}`<br />`POST /v1/memory_stores/{id}/memory_versions/{id}/redact` |
| `ArchiveMemoryStore` | `POST /v1/memory_stores/{id}/archive` |
| `DeleteMemoryStore` | `DELETE /v1/memory_stores/{id}` |

<Note>
  `GetMemoryStore` authorizes reading store metadata, all memories, and memory version history. The `AnthropicReadOnlyAccess`, `AnthropicInferenceAccess`, and `AnthropicLimitedAccess` policies’ `Get*` wildcards include this action.
</Note>

<Note>
  Creating, updating, or deleting an individual memory maps to `UpdateMemoryStore`, not `CreateMemoryStore` or `DeleteMemoryStore`. Redacting a memory version also maps to `UpdateMemoryStore`. A policy that denies `aws-external-anthropic:Delete*` still allows individual-memory deletion and memory-version redaction, and a policy that denies `aws-external-anthropic:Create*` still allows individual-memory creation. To block every write route under `/v1/memory_stores`, deny `CreateMemoryStore`, `UpdateMemoryStore`, `ArchiveMemoryStore`, and `DeleteMemoryStore`. A principal with `CreateSession` can still [attach a store to a session](https://platform.claude.com/docs/en/managed-agents/memory#attach-a-memory-store-to-a-session) with `read_write` access, the default. That session’s agent can then write to the store.
</Note>
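
The following sketch covers both write paths in the note: the direct routes and attaching a store through `CreateSession`. It assumes these are the paths you care about, so review it against your other session grants. `Resource: "*"` is also an assumption.

```python
import json

# Direct writes under /v1/memory_stores.
DIRECT_WRITES = [
    "CreateMemoryStore",
    "UpdateMemoryStore",
    "ArchiveMemoryStore",
    "DeleteMemoryStore",
]
# Indirect write: a new session can attach a store with read_write access.
INDIRECT_WRITES = ["CreateSession"]

statement = {
    "Effect": "Deny",
    "Action": [
        f"aws-external-anthropic:{a}" for a in DIRECT_WRITES + INDIRECT_WRITES
    ],
    "Resource": "*",  # Assumption: deny in every workspace.
}
print(json.dumps(statement, indent=2))
```

Denying `CreateSession` stops the principal from starting any session, not only sessions that attach a store.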

### Webhooks

| Action | Routes authorized |
| ----- | ----- |
| `CreateWebhook` | `POST /v1/webhooks` |
| `GetWebhook` | `GET /v1/webhooks/{id}` |
| `ListWebhooks` | `GET /v1/webhooks` |
| `UpdateWebhook` | `POST /v1/webhooks/{id}` |
| `DeleteWebhook` | `DELETE /v1/webhooks/{id}` |
| `RotateWebhookSecret` | `POST /v1/webhooks/{id}/regenerate_signing_secret` |

<Note>
  Webhook signing secrets are write-only. `GetWebhook` returns webhook metadata only; it does not return the signing secret.
</Note>

<Note>
  `RotateWebhookSecret` is not matched by `aws-external-anthropic:Create*`, `Update*`, or `Delete*` wildcards. A policy that denies those patterns still allows secret rotation. To block every write route under `/v1/webhooks`, deny `CreateWebhook`, `UpdateWebhook`, `DeleteWebhook`, and `RotateWebhookSecret`.
</Note>
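
To spot gaps like this one before you rely on a deny list, you can compare the patterns with the write actions in the table. The following sketch uses a hypothetical `uncovered` helper that approximates IAM wildcard matching with `fnmatch`.

```python
from fnmatch import fnmatchcase

WEBHOOK_WRITES = [
    "CreateWebhook",
    "UpdateWebhook",
    "DeleteWebhook",
    "RotateWebhookSecret",
]


def uncovered(actions, patterns):
    """Hypothetical helper: return the actions that no pattern matches."""
    return [
        a for a in actions
        if not any(fnmatchcase(a.lower(), p.lower()) for p in patterns)
    ]


gaps = uncovered(WEBHOOK_WRITES, ["Create*", "Update*", "Delete*"])
print(gaps)  # ['RotateWebhookSecret']
```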

### User profiles

| Action | Routes authorized |
| ----- | ----- |
| `CreateUserProfile` | `POST /v1/user_profiles` |
| `GetUserProfile` | `GET /v1/user_profiles/{id}` |
| `ListUserProfiles` | `GET /v1/user_profiles` |
| `UpdateUserProfile` | `POST /v1/user_profiles/{id}` |
| `DeleteUserProfile` | `DELETE /v1/user_profiles/{id}` |
| `CreateUserProfileEnrollmentUrl` | `POST /v1/user_profiles/{id}/enrollment_url` |

<Note>
  The user profile actions are account-scoped, like `ListWorkspaces`. A statement whose `Resource` is a workspace ARN does not grant them; use `Resource: "*"`.
</Note>
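
A principal that needs both workspace-level and account-scoped actions can use two statements, as in the following sketch. The ARN is a placeholder, and scoping `CreateInference` to a workspace ARN is an assumption.

```python
import json

# Placeholder ARN: replace it with your workspace's ARN.
WORKSPACE_ARN = (
    "arn:aws:aws-external-anthropic:us-east-1:111122223333:workspace/wrkspc_example"
)

policy = {
    "Version": "2012-10-17",
    "Statement": [
        {
            # Assumption: CreateInference accepts a workspace ARN.
            "Effect": "Allow",
            "Action": ["aws-external-anthropic:CreateInference"],
            "Resource": WORKSPACE_ARN,
        },
        {
            # Account-scoped: a workspace ARN here would not grant these.
            "Effect": "Allow",
            "Action": [
                "aws-external-anthropic:GetUserProfile",
                "aws-external-anthropic:ListUserProfiles",
            ],
            "Resource": "*",
        },
    ],
}
print(json.dumps(policy, indent=2))
```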

<Warning>
  IAM action matching is case-insensitive. The wildcard `aws-external-anthropic:*File` matches `CreateFile`, `GetFile`, and `DeleteFile`, but does not match `ListFiles` (which ends in “files”, not “file”). It also over-matches `CreateUserProfile`, `GetUserProfile`, `UpdateUserProfile`, and `DeleteUserProfile` because “Profile” ends in “file”. If you intend to grant or deny only Files API actions, enumerate them explicitly (`CreateFile`, `GetFile`, `ListFiles`, `DeleteFile`) rather than using a `*File` suffix pattern.
</Warning>
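
The following sketch reproduces both problems locally. It approximates IAM’s case-insensitive matching by lowercasing both sides and calling `fnmatch`; it is not the IAM evaluator.

```python
from fnmatch import fnmatchcase

FILE_ACTIONS = ["CreateFile", "GetFile", "ListFiles", "DeleteFile"]
PROFILE_ACTIONS = [
    "CreateUserProfile",
    "GetUserProfile",
    "ListUserProfiles",
    "UpdateUserProfile",
    "DeleteUserProfile",
]

# Approximation of IAM matching: compare in lowercase.
matched = [
    a for a in FILE_ACTIONS + PROFILE_ACTIONS if fnmatchcase(a.lower(), "*file")
]

missed = [a for a in FILE_ACTIONS if a not in matched]
over_matched = [a for a in PROFILE_ACTIONS if a in matched]

print(missed)  # ['ListFiles']
print(over_matched)  # Every listed profile action except ListUserProfiles.
```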

### Workspaces

| Action | Routes authorized |
| ----- | ----- |
| `CreateWorkspace` | `POST /v1/organizations/workspaces` |
| `GetWorkspace` | `GET /v1/organizations/workspaces/{id}` |
| `ListWorkspaces` | `GET /v1/organizations/workspaces` |
| `UpdateWorkspace` | `POST /v1/organizations/workspaces/{id}` |
| `ArchiveWorkspace` | `POST /v1/organizations/workspaces/{id}/archive` |

<Note>
  Workspaces support only archive, not hard delete. A policy that denies `aws-external-anthropic:Delete*` does not block `ArchiveWorkspace`. To block every write route under `/v1/organizations/workspaces`, deny `CreateWorkspace`, `UpdateWorkspace`, and `ArchiveWorkspace`.
</Note>

### Encryption keys

| Action | Routes authorized |
| ----- | ----- |
| `RegisterKey` | `POST /v1/organizations/external_keys` |
| `GetKey` | `GET /v1/organizations/external_keys/{id}` |
| `ListKeys` | `GET /v1/organizations/external_keys` |
| `UpdateKey` | `POST /v1/organizations/external_keys/{id}` |
| `DisableKey` | `DELETE /v1/organizations/external_keys/{id}` |

<Note>
  These actions manage your organization’s [customer-managed encryption key (CMEK)](https://platform.claude.com/docs/en/manage-claude/cmek-claude-platform-on-aws) registrations, the record of which AWS KMS key ARNs are registered. They do not create, change, or disable the keys in AWS KMS. `DisableKey` removes a registration and is rejected while any workspace still uses the key. In these routes, `{id}` is the URL-encoded KMS key ARN.

  `RegisterKey` and `DisableKey` are not matched by `Create*`, `Update*`, or `Delete*` wildcards. To block every write route under `/v1/organizations/external_keys`, deny `RegisterKey`, `UpdateKey`, and `DisableKey`. External key actions are account-scoped, so a workspace ARN on them has no effect. Use `Resource: "*"`.

  Attaching a registered key to a workspace is a workspace operation, authorized by `CreateWorkspace` or `UpdateWorkspace`. The principal that attaches a key also needs `kms:DescribeKey`, `kms:Encrypt`, and `kms:Decrypt` on that key (see the [prerequisites](https://platform.claude.com/docs/en/manage-claude/cmek-claude-platform-on-aws#prerequisites)).
</Note>
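
The following sketch shows how to build the `{id}` path segment and what a policy for attaching a key to an existing workspace might look like. The key and workspace ARNs are placeholders, and scoping `UpdateWorkspace` to a workspace ARN is an assumption. Check the CMEK prerequisites for the full requirements.

```python
import json
from urllib.parse import quote

# Placeholder ARNs: replace them with your own.
KEY_ARN = (
    "arn:aws:kms:us-east-1:111122223333:key/1234abcd-12ab-34cd-56ef-1234567890ab"
)
WORKSPACE_ARN = (
    "arn:aws:aws-external-anthropic:us-east-1:111122223333:workspace/wrkspc_example"
)

# safe="" also encodes "/", so the ARN stays in a single path segment.
path = "/v1/organizations/external_keys/" + quote(KEY_ARN, safe="")
print(path)

attach_policy = {
    "Version": "2012-10-17",
    "Statement": [
        {
            # Assumption: UpdateWorkspace accepts a workspace ARN.
            "Effect": "Allow",
            "Action": ["aws-external-anthropic:UpdateWorkspace"],
            "Resource": WORKSPACE_ARN,
        },
        {
            # KMS permissions the attaching principal needs on the key.
            "Effect": "Allow",
            "Action": ["kms:DescribeKey", "kms:Encrypt", "kms:Decrypt"],
            "Resource": KEY_ARN,
        },
    ],
}
print(json.dumps(attach_policy, indent=2))
```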

### Compliance

| Action | Routes authorized |
| ----- | ----- |
| `ListComplianceActivities` | `GET /v1/compliance/activities` |

`ListComplianceActivities` authorizes reading the [Activity Feed](https://platform.claude.com/docs/en/manage-claude/compliance-activity-feed) of the [Compliance API](https://platform.claude.com/docs/en/manage-claude/compliance-api). The feed is the organization-wide audit log that includes access transparency events. The route returns an error until you [set up the Compliance API](https://platform.claude.com/docs/en/manage-claude/compliance-api-access) for your organization.

The action is account-scoped, so use `Resource: "*"`. A workspace ARN has no effect. Managed policies with the [`List*` wildcard](https://platform.claude.com/docs/en/api/claude-platform-on-aws-iam-actions#what-the-read-wildcards-grant) include the action.

#### Safety Cases

These actions authorize the [Safety Cases API](https://platform.claude.com/docs/en/manage-claude/enterprise-frontier-safeguards/safety-cases-api?cloud=aws#get-access), which your team uses to review messages that automated safety monitoring flagged:

| Action | Routes authorized |
| ----- | ----- |
| `RevealAccountComplianceReviewCases` | `GET /v1/compliance/review/cases`<br />`GET /v1/compliance/review/cases/{id}` |
| `RevealAccountComplianceReviewNotices` | `GET /v1/compliance/review/notices` |
| `RevealAccountComplianceReviewItem` | `GET /v1/compliance/review/items/{id}` |
| `RespondToAccountComplianceReviewCase` | `POST /v1/compliance/review/cases/{id}/respond` |

When you grant these actions, consider the following:

* **Message content:** Only `RevealAccountComplianceReviewItem` authorizes reading the prompts and responses of flagged messages.
* **Responses:** `RespondToAccountComplianceReviewCase` authorizes responding to a Safety Case, which closes it.
* **Scope:** The actions are account-scoped, so use `Resource: "*"`. You cannot limit them to the Safety Cases of one workspace or region. Grant them only to principals you trust with all of your organization’s Safety Cases and flagged messages.
* **Wildcards:** `Get*` and `List*` do not match these actions, whether the wildcard appears in an `Allow` or a `Deny` statement.
* **Managed policies:** Only `AnthropicFullAccess` includes the actions.
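
One possible split, sketched here, separates principals who see cases and notices from principals who also read message content and respond. The `triage` and `reviewer` roles and the `allow` helper are hypothetical.

```python
import json


def allow(actions):
    """Hypothetical helper: build a policy that allows account-scoped actions."""
    return {
        "Version": "2012-10-17",
        "Statement": [
            {
                "Effect": "Allow",
                "Action": [f"aws-external-anthropic:{a}" for a in actions],
                "Resource": "*",  # Required: the actions are account-scoped.
            }
        ],
    }


# Hypothetical role: cases and notices, but no prompts or responses.
TRIAGE = [
    "RevealAccountComplianceReviewCases",
    "RevealAccountComplianceReviewNotices",
]
# Hypothetical role: also reads flagged messages and closes cases.
REVIEWER = TRIAGE + [
    "RevealAccountComplianceReviewItem",
    "RespondToAccountComplianceReviewCase",
]

triage, reviewer = allow(TRIAGE), allow(REVIEWER)
print(json.dumps(triage, indent=2))
```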

### Telemetry destinations

| Action | Routes authorized |
| ----- | ----- |
| `CreateAccountTelemetryDestination` | `POST /v1/organizations/telemetry_destinations` |
| `GetAccountTelemetryDestination` | `GET /v1/organizations/telemetry_destinations/{id}` |
| `ListAccountTelemetryDestinations` | `GET /v1/organizations/telemetry_destinations` |
| `UpdateAccountTelemetryDestination` | `POST /v1/organizations/telemetry_destinations/{id}` |
| `DeleteAccountTelemetryDestination` | `DELETE /v1/organizations/telemetry_destinations/{id}` |
| `TestAccountTelemetryDestination` | `POST /v1/organizations/telemetry_destinations/{id}/test` |
| `ListAccountTelemetryDestinationWorkspaces` | `GET /v1/organizations/telemetry_destinations/{id}/workspaces` |
| `AddTelemetryDestinationWorkspace` | `POST /v1/organizations/telemetry_destinations/{id}/workspaces/{workspace_id}` |
| `RemoveTelemetryDestinationWorkspace` | `DELETE /v1/organizations/telemetry_destinations/{id}/workspaces/{workspace_id}` |

<Note>
  All of these actions except `AddTelemetryDestinationWorkspace` and `RemoveTelemetryDestinationWorkspace` are account-scoped, so a workspace ARN on them has no effect. Use `Resource: "*"`. A destination can export telemetry from every workspace in the organization, in every region. Grant `CreateAccountTelemetryDestination` and `UpdateAccountTelemetryDestination` only to principals you trust with all of that telemetry.
</Note>

<Note>
  `AddTelemetryDestinationWorkspace` and `RemoveTelemetryDestinationWorkspace` apply to the workspace in the route, and only on a destination whose **Workspaces** option is **Selected**. To change an **All except** list, use `UpdateAccountTelemetryDestination`. A policy that denies `aws-external-anthropic:Create*`, `Update*`, or `Delete*` still allows adding and removing workspaces. To block every write route under `/v1/organizations/telemetry_destinations`, deny `CreateAccountTelemetryDestination`, `UpdateAccountTelemetryDestination`, `DeleteAccountTelemetryDestination`, `TestAccountTelemetryDestination`, `AddTelemetryDestinationWorkspace`, and `RemoveTelemetryDestinationWorkspace`.
</Note>
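
For example, a workspace owner could be allowed to view destinations and to add or remove only their own workspace. The following sketch assumes that role, and the ARN is a placeholder.

```python
import json

PREFIX = "aws-external-anthropic:"
# Placeholder ARN: replace it with your workspace's ARN.
WORKSPACE_ARN = (
    "arn:aws:aws-external-anthropic:us-east-1:111122223333:workspace/wrkspc_example"
)

policy = {
    "Version": "2012-10-17",
    "Statement": [
        {
            # Account-scoped reads need Resource "*".
            "Effect": "Allow",
            "Action": [
                PREFIX + "GetAccountTelemetryDestination",
                PREFIX + "ListAccountTelemetryDestinations",
                PREFIX + "ListAccountTelemetryDestinationWorkspaces",
            ],
            "Resource": "*",
        },
        {
            # These two actions apply to the workspace in the route.
            "Effect": "Allow",
            "Action": [
                PREFIX + "AddTelemetryDestinationWorkspace",
                PREFIX + "RemoveTelemetryDestinationWorkspace",
            ],
            "Resource": WORKSPACE_ARN,
        },
    ],
}
print(json.dumps(policy, indent=2))
```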

### Usage and cost

| Action | Routes authorized |
| ----- | ----- |
| `ListAccountUsage` | `GET /v1/organizations/analytics/usage` |
| `ListAccountCost` | `GET /v1/organizations/analytics/cost` |

<Note>
  These actions authorize the [Usage and Cost Analytics API](https://platform.claude.com/docs/en/manage-claude/usage-cost-analytics-api). Both are account-scoped. Specifying a workspace ARN on these actions has no effect; use `Resource: "*"`.
</Note>
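
A minimal sketch of a policy for a reporting job follows. It assumes the job reads only usage and cost data and signs its requests with SigV4.

```python
import json

# Assumption: SigV4 authentication, so CallWithBearerToken is not needed.
reporting_policy = {
    "Version": "2012-10-17",
    "Statement": [
        {
            "Effect": "Allow",
            "Action": [
                "aws-external-anthropic:ListAccountUsage",
                "aws-external-anthropic:ListAccountCost",
            ],
            "Resource": "*",  # Both actions are account-scoped.
        }
    ],
}
print(json.dumps(reporting_policy, indent=2))
```

Naming the two actions grants less than `List*`, which also matches actions such as `ListComplianceActivities`.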

### Authentication

| Action | Routes authorized |
| ----- | ----- |
| `CallWithBearerToken` | (none) |

`CallWithBearerToken` is an authentication-layer permission that authorizes a principal to authenticate through an API key (bearer token) rather than AWS SigV4. It does not map to a route. Grant it alongside the route-mapped actions you want the API key holder to perform.
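
The following sketch pairs the authentication permission with two route-mapped actions. Using `Resource: "*"` for `CallWithBearerToken` is an assumption that mirrors the managed policies. The workspace ARN is a placeholder, and scoping the inference actions to it is also an assumption.

```python
import json

# Placeholder ARN: replace it with your workspace's ARN.
WORKSPACE_ARN = (
    "arn:aws:aws-external-anthropic:us-east-1:111122223333:workspace/wrkspc_example"
)

api_key_policy = {
    "Version": "2012-10-17",
    "Statement": [
        {
            # Allows authenticating with an API key; grants no route by itself.
            "Effect": "Allow",
            "Action": ["aws-external-anthropic:CallWithBearerToken"],
            "Resource": "*",  # Assumption: mirrors the managed policies.
        },
        {
            # The routes the API key holder can call.
            "Effect": "Allow",
            "Action": [
                "aws-external-anthropic:CreateInference",
                "aws-external-anthropic:CountTokens",
            ],
            "Resource": WORKSPACE_ARN,  # Assumption: workspace-scoped actions.
        },
    ],
}
print(json.dumps(api_key_policy, indent=2))
```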

### Console access

| Action | Routes authorized |
| ----- | ----- |
| `AssumeConsole` | (none) |

`AssumeConsole` authorizes a principal to open the Claude Console for its Claude Platform on AWS organization through the AWS Console federation flow. It does not map to a route or bind to a workspace ARN, so a statement that grants it needs `Resource: "*"`. Grant it to principals who should be able to sign in to the Claude Console from the Claude Platform on AWS service page in the AWS Console. See [Using the Claude Console](https://platform.claude.com/docs/en/build-with-claude/claude-platform-on-aws#using-the-claude-console) for the sign-in flow and what each Claude Console role (Admin or Developer) can do.

A Claude Console session covers the whole organization, not one workspace, and some Claude Console pages bypass IAM action checks. On those pages, a principal with either Claude Console role can see the whole organization’s usage, cost, and rate limits, regardless of what its IAM policies allow. With the Admin role, it can also see request metadata on the **Logs** page and change settings outside IAM, such as spend limits for the organization and each workspace. Grant `AssumeConsole` only to principals you trust to see and act on the whole organization. [Claude Console pages available on Claude Platform on AWS](https://platform.claude.com/docs/en/build-with-claude/claude-platform-on-aws#available-pages) shows which pages check IAM actions and which bypass them.

On the **Rate limits** page, viewing limits bypasses IAM action checks, but **Request higher limits** does not. `ListAccountRateLimitIncreaseRequests` authorizes seeing the button, and `CreateAccountRateLimitIncreaseRequest` authorizes sending a request. The button also needs the Admin role. Both actions are account-scoped. A statement whose `Resource` is a workspace ARN does not grant them; use `Resource: "*"`. They have no public API route, so the tables in [Route-to-action mapping](https://platform.claude.com/docs/en/api/claude-platform-on-aws-iam-actions#route-to-action-mapping) don’t list them. See [Rate limits and quotas](https://platform.claude.com/docs/en/build-with-claude/claude-platform-on-aws#rate-limits-and-quotas).
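
The following sketch grants console sign-in plus rate limit increase requests. The button also needs the Claude Console Admin role, which the principal selects at sign-in.

```python
import json

# The button requires the Admin role, which the principal selects at sign-in.
console_policy = {
    "Version": "2012-10-17",
    "Statement": [
        {
            "Effect": "Allow",
            "Action": [
                # Sign in to the Claude Console.
                "aws-external-anthropic:AssumeConsole",
                # See the "Request higher limits" button.
                "aws-external-anthropic:ListAccountRateLimitIncreaseRequests",
                # Send a request.
                "aws-external-anthropic:CreateAccountRateLimitIncreaseRequest",
            ],
            "Resource": "*",  # None of these actions bind to a workspace ARN.
        }
    ],
}
print(json.dumps(console_policy, indent=2))
```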

## Route-to-action mapping

The following tables list the public API routes on Claude Platform on AWS and the IAM action required to call each one. Each IAM action also authorizes requests that use the `anthropic-beta` header; beta variants of a route do not require a separate IAM action.

CloudTrail classifies each action as either a Data event (high-volume, data-plane operations) or a Management event (control-plane operations). Vault and webhook actions are Management events because they hold secrets (vault credentials and webhook signing secrets) and benefit from default-on audit logging. Workspace, external key, telemetry destination, compliance, and rate limit increase request actions are also Management events because they are organization-scoped control-plane operations. All other actions are Data events, including inference, batch, model, file, skill, user profile, usage and cost, and the remaining Claude Managed Agents actions.

| Method | Route | IAM action | CloudTrail event type |
| ----- | ----- | ----- | ----- |
| `POST` | `/v1/messages` | `CreateInference` | Data |
| `POST` | `/v1/messages/count_tokens` | `CountTokens` | Data |
| `POST` | `/v1/messages/batches` | `CreateBatchInference` | Data |
| `GET` | `/v1/messages/batches` | `ListBatchInferences` | Data |
| `GET` | `/v1/messages/batches/{id}` | `GetBatchInference` | Data |
| `GET` | `/v1/messages/batches/{id}/results` | `GetBatchInference` | Data |
| `POST` | `/v1/messages/batches/{id}/cancel` | `CancelBatchInference` | Data |
| `DELETE` | `/v1/messages/batches/{id}` | `DeleteBatchInference` | Data |
| `GET` | `/v1/models` | `ListModels` | Data |
| `GET` | `/v1/models/{id}` | `GetModel` | Data |
| `POST` | `/v1/files` | `CreateFile` | Data |
| `GET` | `/v1/files` | `ListFiles` | Data |
| `GET` | `/v1/files/{id}` | `GetFile` | Data |
| `GET` | `/v1/files/{id}/content` | `GetFile` | Data |
| `DELETE` | `/v1/files/{id}` | `DeleteFile` | Data |
| `POST` | `/v1/skills` | `CreateSkill` | Data |
| `GET` | `/v1/skills` | `ListSkills` | Data |
| `GET` | `/v1/skills/{id}` | `GetSkill` | Data |
| `DELETE` | `/v1/skills/{id}` | `DeleteSkill` | Data |
| `POST` | `/v1/skills/{id}/versions` | `UpdateSkill` | Data |
| `GET` | `/v1/skills/{id}/versions` | `GetSkill` | Data |
| `GET` | `/v1/skills/{id}/versions/{version}` | `GetSkill` | Data |
| `GET` | `/v1/skills/{id}/versions/{version}/content` | `GetSkill` | Data |
| `DELETE` | `/v1/skills/{id}/versions/{version}` | `UpdateSkill` | Data |
| `POST` | `/v1/user_profiles` | `CreateUserProfile` | Data |
| `GET` | `/v1/user_profiles` | `ListUserProfiles` | Data |
| `GET` | `/v1/user_profiles/{id}` | `GetUserProfile` | Data |
| `POST` | `/v1/user_profiles/{id}` | `UpdateUserProfile` | Data |
| `DELETE` | `/v1/user_profiles/{id}` | `DeleteUserProfile` | Data |
| `POST` | `/v1/user_profiles/{id}/enrollment_url` | `CreateUserProfileEnrollmentUrl` | Data |
| `POST` | `/v1/organizations/workspaces` | `CreateWorkspace` | Management |
| `GET` | `/v1/organizations/workspaces` | `ListWorkspaces` | Management |
| `GET` | `/v1/organizations/workspaces/{id}` | `GetWorkspace` | Management |
| `POST` | `/v1/organizations/workspaces/{id}` | `UpdateWorkspace` | Management |
| `POST` | `/v1/organizations/workspaces/{id}/archive` | `ArchiveWorkspace` | Management |
| `POST` | `/v1/organizations/external_keys` | `RegisterKey` | Management |
| `GET` | `/v1/organizations/external_keys` | `ListKeys` | Management |
| `GET` | `/v1/organizations/external_keys/{id}` | `GetKey` | Management |
| `POST` | `/v1/organizations/external_keys/{id}` | `UpdateKey` | Management |
| `DELETE` | `/v1/organizations/external_keys/{id}` | `DisableKey` | Management |
| `POST` | `/v1/organizations/telemetry_destinations` | `CreateAccountTelemetryDestination` | Management |
| `GET` | `/v1/organizations/telemetry_destinations` | `ListAccountTelemetryDestinations` | Management |
| `GET` | `/v1/organizations/telemetry_destinations/{id}` | `GetAccountTelemetryDestination` | Management |
| `POST` | `/v1/organizations/telemetry_destinations/{id}` | `UpdateAccountTelemetryDestination` | Management |
| `DELETE` | `/v1/organizations/telemetry_destinations/{id}` | `DeleteAccountTelemetryDestination` | Management |
| `POST` | `/v1/organizations/telemetry_destinations/{id}/test` | `TestAccountTelemetryDestination` | Management |
| `GET` | `/v1/organizations/telemetry_destinations/{id}/workspaces` | `ListAccountTelemetryDestinationWorkspaces` | Management |
| `POST` | `/v1/organizations/telemetry_destinations/{id}/workspaces/{workspace_id}` | `AddTelemetryDestinationWorkspace` | Management |
| `DELETE` | `/v1/organizations/telemetry_destinations/{id}/workspaces/{workspace_id}` | `RemoveTelemetryDestinationWorkspace` | Management |
| `GET` | `/v1/compliance/activities` | `ListComplianceActivities` | Management |
| `GET` | `/v1/compliance/review/cases` | `RevealAccountComplianceReviewCases` | Management |
| `GET` | `/v1/compliance/review/cases/{id}` | `RevealAccountComplianceReviewCases` | Management |
| `POST` | `/v1/compliance/review/cases/{id}/respond` | `RespondToAccountComplianceReviewCase` | Management |
| `GET` | `/v1/compliance/review/notices` | `RevealAccountComplianceReviewNotices` | Management |
| `GET` | `/v1/compliance/review/items/{id}` | `RevealAccountComplianceReviewItem` | Management |
| `POST` | `/v1/agents` | `CreateAgent` | Data |
| `GET` | `/v1/agents` | `ListAgents` | Data |
| `GET` | `/v1/agents/{id}` | `GetAgent` | Data |
| `POST` | `/v1/agents/{id}` | `UpdateAgent` | Data |
| `POST` | `/v1/agents/{id}/archive` | `ArchiveAgent` | Data |
| `GET` | `/v1/agents/{id}/versions` | `GetAgent` | Data |
| `POST` | `/v1/sessions` | `CreateSession` | Data |
| `GET` | `/v1/sessions` | `ListSessions` | Data |
| `GET` | `/v1/sessions/{id}` | `GetSession` | Data |
| `POST` | `/v1/sessions/{id}` | `UpdateSession` | Data |
| `POST` | `/v1/sessions/{id}/archive` | `ArchiveSession` | Data |
| `DELETE` | `/v1/sessions/{id}` | `DeleteSession` | Data |
| `GET` | `/v1/sessions/{id}/events` | `GetSession` | Data |
| `POST` | `/v1/sessions/{id}/events` | `UpdateSession` | Data |
| `GET` | `/v1/sessions/{id}/events/stream` | `GetSession` | Data |
| `GET` | `/v1/sessions/{id}/resources` | `GetSession` | Data |
| `GET` | `/v1/sessions/{id}/resources/{id}` | `GetSession` | Data |
| `POST` | `/v1/sessions/{id}/resources` | `UpdateSession` | Data |
| `POST` | `/v1/sessions/{id}/resources/{id}` | `UpdateSession` | Data |
| `DELETE` | `/v1/sessions/{id}/resources/{id}` | `UpdateSession` | Data |
| `GET` | `/v1/sessions/{id}/threads` | `GetSession` | Data |
| `GET` | `/v1/sessions/{id}/threads/{id}` | `GetSession` | Data |
| `GET` | `/v1/sessions/{id}/threads/{id}/events` | `GetSession` | Data |
| `GET` | `/v1/sessions/{id}/threads/{id}/stream` | `GetSession` | Data |
| `POST` | `/v1/sessions/{id}/threads/{id}/archive` | `UpdateSession` | Data |
| `POST` | `/v1/environments` | `CreateEnvironment` | Data |
| `GET` | `/v1/environments` | `ListEnvironments` | Data |
| `GET` | `/v1/environments/{id}` | `GetEnvironment` | Data |
| `POST` | `/v1/environments/{id}` | `UpdateEnvironment` | Data |
| `POST` | `/v1/environments/{id}/archive` | `ArchiveEnvironment` | Data |
| `DELETE` | `/v1/environments/{id}` | `DeleteEnvironment` | Data |
| `GET` | `/v1/environments/{id}/work` | `GetEnvironment` | Data |
| `GET` | `/v1/environments/{id}/work/poll` | `ProcessEnvironmentWork` | Data |
| `GET` | `/v1/environments/{id}/work/{work_id}` | `GetEnvironment` | Data |
| `GET` | `/v1/environments/{id}/work/stats` | `GetEnvironment` | Data |
| `POST` | `/v1/environments/{id}/work/{work_id}` | `ProcessEnvironmentWork` | Data |
| `POST` | `/v1/environments/{id}/work/{work_id}/ack` | `ProcessEnvironmentWork` | Data |
| `POST` | `/v1/environments/{id}/work/{work_id}/heartbeat` | `ProcessEnvironmentWork` | Data |
| `POST` | `/v1/environments/{id}/work/{work_id}/stop` | `ProcessEnvironmentWork` | Data |
| `POST` | `/v1/vaults` | `CreateVault` | Management |
| `GET` | `/v1/vaults` | `ListVaults` | Management |
| `GET` | `/v1/vaults/{id}` | `GetVault` | Management |
| `POST` | `/v1/vaults/{id}` | `UpdateVault` | Management |
| `POST` | `/v1/vaults/{id}/archive` | `ArchiveVault` | Management |
| `DELETE` | `/v1/vaults/{id}` | `DeleteVault` | Management |
| `GET` | `/v1/vaults/{id}/credentials` | `GetVault` | Management |
| `POST` | `/v1/vaults/{id}/credentials` | `UpdateVault` | Management |
| `GET` | `/v1/vaults/{id}/credentials/{id}` | `GetVault` | Management |
| `POST` | `/v1/vaults/{id}/credentials/{id}` | `UpdateVault` | Management |
| `POST` | `/v1/vaults/{id}/credentials/{id}/archive` | `UpdateVault` | Management |
| `DELETE` | `/v1/vaults/{id}/credentials/{id}` | `UpdateVault` | Management |
| `POST` | `/v1/memory_stores` | `CreateMemoryStore` | Data |
| `GET` | `/v1/memory_stores` | `ListMemoryStores` | Data |
| `GET` | `/v1/memory_stores/{id}` | `GetMemoryStore` | Data |
| `POST` | `/v1/memory_stores/{id}` | `UpdateMemoryStore` | Data |
| `POST` | `/v1/memory_stores/{id}/archive` | `ArchiveMemoryStore` | Data |
| `DELETE` | `/v1/memory_stores/{id}` | `DeleteMemoryStore` | Data |
| `POST` | `/v1/memory_stores/{id}/memories` | `UpdateMemoryStore` | Data |
| `GET` | `/v1/memory_stores/{id}/memories` | `GetMemoryStore` | Data |
| `GET` | `/v1/memory_stores/{id}/memories/{id}` | `GetMemoryStore` | Data |
| `POST` | `/v1/memory_stores/{id}/memories/{id}` | `UpdateMemoryStore` | Data |
| `DELETE` | `/v1/memory_stores/{id}/memories/{id}` | `UpdateMemoryStore` | Data |
| `GET` | `/v1/memory_stores/{id}/memory_versions` | `GetMemoryStore` | Data |
| `GET` | `/v1/memory_stores/{id}/memory_versions/{id}` | `GetMemoryStore` | Data |
| `POST` | `/v1/memory_stores/{id}/memory_versions/{id}/redact` | `UpdateMemoryStore` | Data |
| `GET` | `/v1/webhooks` | `ListWebhooks` | Management |
| `GET` | `/v1/webhooks/{id}` | `GetWebhook` | Management |
| `POST` | `/v1/webhooks` | `CreateWebhook` | Management |
| `POST` | `/v1/webhooks/{id}` | `UpdateWebhook` | Management |
| `DELETE` | `/v1/webhooks/{id}` | `DeleteWebhook` | Management |
| `POST` | `/v1/webhooks/{id}/regenerate_signing_secret` | `RotateWebhookSecret` | Management |

| Method | Route | IAM action | CloudTrail event type |
| ----- | ----- | ----- | ----- |
| `GET` | `/v1/organizations/analytics/usage` | `ListAccountUsage` | Data |
| `GET` | `/v1/organizations/analytics/cost` | `ListAccountCost` | Data |

Public API routes that do not appear in these tables are unavailable on Claude Platform on AWS, and the gateway denies requests to them.

<Note>
  The only Admin API routes available on Claude Platform on AWS are the workspace, external key, telemetry destination, and Usage and Cost Analytics API routes. You can also create, update, or archive workspaces in the AWS Console or, with the Admin role, in the Claude Console. You can register and attach encryption keys in the Claude Console as well.
</Note>
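
To turn the route tables into a policy, look up each route a principal calls and allow the matching action. The following is a minimal sketch for a reporting role that calls only the two analytics routes. It assumes these organization-level actions do not bind to a workspace ARN and therefore need `Resource: "*"`. The `Sid` is a hypothetical label that records that assumption, because IAM policy JSON has no comment syntax.

```json
{
  "Version": "2012-10-17",
  "Statement": [
    {
      "Sid": "AnalyticsReadAssumedAccountScoped",
      "Effect": "Allow",
      "Action": [
        "aws-external-anthropic:ListAccountUsage",
        "aws-external-anthropic:ListAccountCost"
      ],
      "Resource": "*"
    }
  ]
}
```

This sketch assumes SigV4 authentication. A principal that uses an API key also needs `CallWithBearerToken`.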

## Managed policies

AWS provides five managed policies for Claude Platform on AWS. All five apply to `Resource: "*"`.

| Policy | Grants |
| ----- | ----- |
| `AnthropicFullAccess` | `aws-external-anthropic:*` |
| `AnthropicReadOnlyAccess` | `Get*`, `List*`, `CallWithBearerToken` |
| `AnthropicInferenceAccess` | `Get*`, `List*`, `CreateInference`, `CreateBatchInference`, `CancelBatchInference`, `DeleteBatchInference`, `CountTokens`, `CallWithBearerToken` |
| `AnthropicLimitedAccess` | All `AnthropicInferenceAccess` actions, plus all Claude Managed Agents actions (agents, sessions, environments, vaults, memory stores, webhooks, and self-hosted environment work) and [conditional `AssumeConsole`](https://platform.claude.com/docs/en/api/claude-platform-on-aws-iam-actions#policies-for-the-claude-console) |
| `AnthropicSelfHostedEnvironmentAccess` | `GetEnvironment`, `ProcessEnvironmentWork`, `GetSession`, `UpdateSession`, `GetSkill`, `CallWithBearerToken` |

### What the read wildcards grant

`AnthropicReadOnlyAccess`, `AnthropicInferenceAccess`, and `AnthropicLimitedAccess` include the `Get*` and `List*` wildcards. A principal with any of these policies can read every API resource except those under [Safety Cases](https://platform.claude.com/docs/en/api/claude-platform-on-aws-iam-actions#safety-cases). To limit what a principal can read, replace the managed policy with a custom policy that lists only the actions it needs.
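
As one possible shape for such a custom policy, the sketch below names individual read actions instead of using wildcards. The choice of actions, the `Sid`, and the workspace ARN are illustrative assumptions, so adjust them to what your principal actually reads.

```json
{
  "Version": "2012-10-17",
  "Statement": [
    {
      "Sid": "ExampleNarrowReadOnPlaceholderWorkspace",
      "Effect": "Allow",
      "Action": [
        "aws-external-anthropic:GetWorkspace",
        "aws-external-anthropic:GetModel",
        "aws-external-anthropic:ListModels",
        "aws-external-anthropic:ListBatchInferences"
      ],
      "Resource": "arn:aws:aws-external-anthropic:us-west-2:123456789012:workspace/wrkspc_01AbCdEf23GhIj"
    }
  ]
}
```

The sketch leaves out `GetBatchInference` on purpose, because that action also authorizes downloading batch results.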

The wildcards grant read access to all content in every workspace, including:

* [File contents](https://platform.claude.com/docs/en/api/claude-platform-on-aws-iam-actions#files)
* [Skill contents](https://platform.claude.com/docs/en/api/claude-platform-on-aws-iam-actions#skills)
* [Batch results](https://platform.claude.com/docs/en/api/claude-platform-on-aws-iam-actions#batch-processing)
* [Session conversation history](https://platform.claude.com/docs/en/api/claude-platform-on-aws-iam-actions#sessions)
* [Memory store contents](https://platform.claude.com/docs/en/api/claude-platform-on-aws-iam-actions#memory-stores)

They also grant read access to settings and records, including these:

| Resource | What a principal can read |
| ----- | ----- |
| [Agents](https://platform.claude.com/docs/en/api/claude-platform-on-aws-iam-actions#agents) and [environments](https://platform.claude.com/docs/en/api/claude-platform-on-aws-iam-actions#environments) | Each agent and environment |
| [Vaults](https://platform.claude.com/docs/en/api/claude-platform-on-aws-iam-actions#vaults) and [webhooks](https://platform.claude.com/docs/en/api/claude-platform-on-aws-iam-actions#webhooks) | Each vault and webhook, but never credential secrets or signing secrets |
| [User profiles](https://platform.claude.com/docs/en/api/claude-platform-on-aws-iam-actions#user-profiles) | Every user profile in the account |
| [Encryption keys](https://platform.claude.com/docs/en/api/claude-platform-on-aws-iam-actions#encryption-keys) | Registered key ARNs and metadata, but never key material |
| [Compliance](https://platform.claude.com/docs/en/api/claude-platform-on-aws-iam-actions#compliance) | The organization’s Activity Feed, if the Compliance API is on |
| [Telemetry destinations](https://platform.claude.com/docs/en/api/claude-platform-on-aws-iam-actions#telemetry-destinations) | The organization’s destinations, but never their header values |
| [Usage and cost](https://platform.claude.com/docs/en/api/claude-platform-on-aws-iam-actions#usage-and-cost) | The organization’s usage and cost data |

### Policies for inference

`AnthropicInferenceAccess` is the narrowest managed policy sufficient to run inference. It covers both synchronous and batch inference, and it includes the [read wildcards](https://platform.claude.com/docs/en/api/claude-platform-on-aws-iam-actions#what-the-read-wildcards-grant). It does not grant the following:

* File creation or deletion
* Skill management
* User profile management
* Workspace mutation
* Encryption key management
* Telemetry destination management
* Any Claude Managed Agents write action (create, update, archive, delete, process, or rotate)

To run inference and also use every Claude Managed Agents action, attach `AnthropicLimitedAccess`.

To prevent all model calls, deny both `CreateInference` and `CreateBatchInference`. They are separate actions, so denying one does not block the other.
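
A minimal sketch of that deny follows. It assumes you want the block to cover every workspace, hence `Resource: "*"`; the `Sid` is a hypothetical label.

```json
{
  "Version": "2012-10-17",
  "Statement": [
    {
      "Sid": "ExampleDenySyncAndBatchInference",
      "Effect": "Deny",
      "Action": [
        "aws-external-anthropic:CreateInference",
        "aws-external-anthropic:CreateBatchInference"
      ],
      "Resource": "*"
    }
  ]
}
```

An explicit `Deny` overrides any `Allow` in IAM evaluation, so this statement takes effect even when a broader managed policy is attached to the same principal. To block only one workspace, replace `"*"` with that workspace's ARN.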

### Policy for self-hosted sandboxes

`AnthropicSelfHostedEnvironmentAccess` is the narrowest managed policy sufficient to run a [self-hosted sandbox](https://platform.claude.com/docs/en/managed-agents/self-hosted-sandboxes) worker. Attach it to the principal your environment worker authenticates as.
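
Because managed policies apply to `Resource: "*"`, you might prefer a custom version limited to one workspace. The sketch below reuses the managed policy's action list. It assumes the five routed actions bind to a workspace ARN, and the ARN and `Sid` values are placeholders.

```json
{
  "Version": "2012-10-17",
  "Statement": [
    {
      "Sid": "WorkerActionsAssumedWorkspaceScoped",
      "Effect": "Allow",
      "Action": [
        "aws-external-anthropic:GetEnvironment",
        "aws-external-anthropic:ProcessEnvironmentWork",
        "aws-external-anthropic:GetSession",
        "aws-external-anthropic:UpdateSession",
        "aws-external-anthropic:GetSkill"
      ],
      "Resource": "arn:aws:aws-external-anthropic:us-west-2:123456789012:workspace/wrkspc_01AbCdEf23GhIj"
    },
    {
      "Sid": "ApiKeyAuthentication",
      "Effect": "Allow",
      "Action": "aws-external-anthropic:CallWithBearerToken",
      "Resource": "*"
    }
  ]
}
```

`CallWithBearerToken` gets its own statement because it does not bind to a workspace ARN.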

### Policies for the Claude Console

To open the Claude Console, a principal needs `AssumeConsole` (see [Console access](https://platform.claude.com/docs/en/api/claude-platform-on-aws-iam-actions#console-access)). `AnthropicFullAccess` allows it through `aws-external-anthropic:*`. `AnthropicLimitedAccess` allows it only under a condition (see [AnthropicLimitedAccess in the AWS Managed Policy Reference](https://docs.aws.amazon.com/aws-managed-policy/latest/reference/AnthropicLimitedAccess.html)). A custom policy can also grant `aws-external-anthropic:AssumeConsole`.
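
A minimal sketch of such a custom policy follows, assuming you want an unconditional grant. It uses `Resource: "*"` because `AssumeConsole` does not bind to a workspace ARN; the `Sid` is a hypothetical label.

```json
{
  "Version": "2012-10-17",
  "Statement": [
    {
      "Sid": "ExampleUnconditionalConsoleAccess",
      "Effect": "Allow",
      "Action": "aws-external-anthropic:AssumeConsole",
      "Resource": "*"
    }
  ]
}
```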

## Example policies

### Synchronous inference on a single workspace

Grants the minimal permissions for an IAM principal that runs inference against one production workspace:

```json
{
  "Version": "2012-10-17",
  "Statement": [
    {
      "Effect": "Allow",
      "Action": [
        "aws-external-anthropic:CreateInference",
        "aws-external-anthropic:CountTokens",
        "aws-external-anthropic:GetModel",
        "aws-external-anthropic:ListModels",
        "aws-external-anthropic:GetWorkspace"
      ],
      "Resource": "arn:aws:aws-external-anthropic:us-west-2:123456789012:workspace/wrkspc_01AbCdEf23GhIj"
    }
  ]
}
```

<Note>
  `ListWorkspaces` is account-scoped (see [Provisioning automation](https://platform.claude.com/docs/en/api/claude-platform-on-aws-iam-actions#provisioning-automation)). If the principal needs to enumerate workspaces, add a separate `Allow` statement for `ListWorkspaces` with `Resource: "*"`.

  This policy assumes AWS SigV4 authentication. If the principal authenticates with an API key, add a separate `Allow` statement for `aws-external-anthropic:CallWithBearerToken` with `Resource: "*"`. `CallWithBearerToken` is a route-less action that does not bind to a workspace ARN. See [Per-customer workspace isolation](https://platform.claude.com/docs/en/api/claude-platform-on-aws-iam-actions#per-customer-workspace-isolation) for the two-statement pattern.
</Note>
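
The sketch below extends the policy with both additions from the note. It assumes the principal needs to enumerate workspaces and authenticates with an API key; the `Sid` values are hypothetical labels, and you can drop either extra statement if it does not apply.

```json
{
  "Version": "2012-10-17",
  "Statement": [
    {
      "Sid": "InferenceOnOneWorkspace",
      "Effect": "Allow",
      "Action": [
        "aws-external-anthropic:CreateInference",
        "aws-external-anthropic:CountTokens",
        "aws-external-anthropic:GetModel",
        "aws-external-anthropic:ListModels",
        "aws-external-anthropic:GetWorkspace"
      ],
      "Resource": "arn:aws:aws-external-anthropic:us-west-2:123456789012:workspace/wrkspc_01AbCdEf23GhIj"
    },
    {
      "Sid": "OptionalEnumerateWorkspaces",
      "Effect": "Allow",
      "Action": "aws-external-anthropic:ListWorkspaces",
      "Resource": "*"
    },
    {
      "Sid": "OptionalApiKeyAuthentication",
      "Effect": "Allow",
      "Action": "aws-external-anthropic:CallWithBearerToken",
      "Resource": "*"
    }
  ]
}
```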

### Per-customer workspace isolation

Restricts a role to a single workspace:

```json
{
  "Version": "2012-10-17",
  "Statement": [
    {
      "Effect": "Allow",
      "Action": "aws-external-anthropic:*",
      "Resource": "arn:aws:aws-external-anthropic:us-west-2:123456789012:workspace/wrkspc_01AbCdEf23GhIj"
    },
    {
      "Effect": "Allow",
      "Action": "aws-external-anthropic:CallWithBearerToken",
      "Resource": "*"
    }
  ]
}
```

The second statement grants `CallWithBearerToken` on `Resource: "*"` so the role can authenticate with an API key. That action does not bind to a workspace ARN, so the first statement does not grant it. Omit the second statement if the role uses SigV4 only.

The `aws-external-anthropic:*` wildcard in the first statement also matches account-scoped actions, such as `CreateWorkspace` and `ListWorkspaces`. The workspace ARN in `Resource` silently filters them out, so the role does not receive them.

The [encryption key actions](https://platform.claude.com/docs/en/api/claude-platform-on-aws-iam-actions#encryption-keys) and the account-scoped [telemetry destination actions](https://platform.claude.com/docs/en/api/claude-platform-on-aws-iam-actions#telemetry-destinations) are among those filtered out. The role can still attach an already-registered encryption key to its own workspace through `UpdateWorkspace`. Given a telemetry destination’s ID, it can also add its own workspace to that destination or remove the workspace from it.

Like `CallWithBearerToken`, `AssumeConsole` does not bind to a workspace ARN, so the first statement does not grant it, and the second statement does not list it. See [Console access](https://platform.claude.com/docs/en/api/claude-platform-on-aws-iam-actions#console-access) for why a role limited to one workspace should not have it.
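
Not granting `AssumeConsole` here does not stop another attached policy from granting it. If that is a concern, one option is an explicit deny like the sketch below. It is an optional safeguard rather than part of the isolation pattern, and the `Sid` is a hypothetical label.

```json
{
  "Version": "2012-10-17",
  "Statement": [
    {
      "Sid": "OptionalDenyConsoleAccess",
      "Effect": "Deny",
      "Action": "aws-external-anthropic:AssumeConsole",
      "Resource": "*"
    }
  ]
}
```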

### Feature lockdown for a ZDR-sensitive workspace

Blocks batch creation and file uploads on a specific workspace while leaving synchronous inference available. Use it when a workspace handles [Zero Data Retention (ZDR)](https://platform.claude.com/docs/en/manage-claude/api-and-data-retention) data that must not persist server-side. A Deny-only policy grants no permissions on its own, so attach this one alongside an Allow policy such as `AnthropicInferenceAccess` or the [single-workspace example](https://platform.claude.com/docs/en/api/claude-platform-on-aws-iam-actions#synchronous-inference-on-a-single-workspace):

```json
{
  "Version": "2012-10-17",
  "Statement": [
    {
      "Effect": "Deny",
      "Action": [
        "aws-external-anthropic:CreateBatchInference",
        "aws-external-anthropic:CreateFile"
      ],
      "Resource": "arn:aws:aws-external-anthropic:us-west-2:123456789012:workspace/wrkspc_01AbCdEf23GhIj"
    }
  ]
}
```

<Note>
  This policy blocks creation only; other file and batch actions are denied only if you list them too. To block all file and batch access on the workspace, also deny `aws-external-anthropic:GetFile`, `aws-external-anthropic:ListFiles`, `aws-external-anthropic:DeleteFile`, `aws-external-anthropic:GetBatchInference`, `aws-external-anthropic:ListBatchInferences`, `aws-external-anthropic:CancelBatchInference`, and `aws-external-anthropic:DeleteBatchInference`.
</Note>
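
Combining the creation deny with the actions listed in the note gives a sketch of the complete lockdown. The workspace ARN is the same placeholder as above, and the `Sid` is a hypothetical label.

```json
{
  "Version": "2012-10-17",
  "Statement": [
    {
      "Sid": "ExampleDenyAllFileAndBatchActions",
      "Effect": "Deny",
      "Action": [
        "aws-external-anthropic:CreateFile",
        "aws-external-anthropic:GetFile",
        "aws-external-anthropic:ListFiles",
        "aws-external-anthropic:DeleteFile",
        "aws-external-anthropic:CreateBatchInference",
        "aws-external-anthropic:GetBatchInference",
        "aws-external-anthropic:ListBatchInferences",
        "aws-external-anthropic:CancelBatchInference",
        "aws-external-anthropic:DeleteBatchInference"
      ],
      "Resource": "arn:aws:aws-external-anthropic:us-west-2:123456789012:workspace/wrkspc_01AbCdEf23GhIj"
    }
  ]
}
```

Because this version also denies the delete actions, a principal under it cannot clean up existing files or batches. Remove those first, or remove them with a different principal.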

### Provisioning automation

<Note>
  Besides the Admin API, you can create, update, or archive workspaces in the AWS Console or, with the Admin role, in the Claude Console.
</Note>

Grants a CI/CD role the actions needed to create and manage workspaces, without any inference permissions:

```json
{
  "Version": "2012-10-17",
  "Statement": [
    {
      "Effect": "Allow",
      "Action": [
        "aws-external-anthropic:CreateWorkspace",
        "aws-external-anthropic:GetWorkspace",
        "aws-external-anthropic:ListWorkspaces",
        "aws-external-anthropic:UpdateWorkspace",
        "aws-external-anthropic:ArchiveWorkspace"
      ],
      "Resource": "*"
    }
  ]
}
```

`CreateWorkspace` and `ListWorkspaces` are account-scoped actions. An `Allow` statement that scopes them to a workspace ARN does not grant them, so use `Resource: "*"`.
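
If the role should modify only known workspaces, you could split the actions by scope, as in the sketch below. It leaves out `ArchiveWorkspace`; the ARN and `Sid` values are placeholders.

```json
{
  "Version": "2012-10-17",
  "Statement": [
    {
      "Sid": "AccountScopedActions",
      "Effect": "Allow",
      "Action": [
        "aws-external-anthropic:CreateWorkspace",
        "aws-external-anthropic:ListWorkspaces"
      ],
      "Resource": "*"
    },
    {
      "Sid": "WorkspaceScopedActions",
      "Effect": "Allow",
      "Action": [
        "aws-external-anthropic:GetWorkspace",
        "aws-external-anthropic:UpdateWorkspace"
      ],
      "Resource": "arn:aws:aws-external-anthropic:us-west-2:123456789012:workspace/wrkspc_01AbCdEf23GhIj"
    }
  ]
}
```

The trade-off is that the role cannot read or update a workspace it creates until you add that workspace's ARN to the second statement.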

## See also

* [Claude Platform on AWS](https://platform.claude.com/docs/en/build-with-claude/claude-platform-on-aws) for setup, authentication, and platform overview
* [AWS IAM User Guide](https://docs.aws.amazon.com/IAM/latest/UserGuide/introduction.html) for IAM policy syntax and evaluation logic
* [AWS CloudTrail User Guide](https://docs.aws.amazon.com/awscloudtrail/latest/userguide/) for audit logging configuration