---
title: IAM permissions for Claude Models on Google Cloud (Anthropic managed)
url: https://platform.claude.com/docs/en/api/claude-models-on-google-cloud-anthropic-managed-iam-permissions
description: Look up Google Cloud IAM permissions, predefined roles, and audit log types for Claude Models on Google Cloud (Anthropic managed).
---

Claude Models on Google Cloud (Anthropic managed) uses Google Cloud IAM for access control. Every API route needs one permission from the `claude.googleapis.com` service. If the caller doesn’t hold that permission, Google Cloud returns an HTTP 403 error. Three predefined roles bundle the permissions. For setup and authentication, see [Claude Models on Google Cloud (Anthropic managed)](https://platform.claude.com/docs/en/build-with-claude/claude-models-on-google-cloud/anthropic-managed).
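A client can make these 403 errors easier to diagnose by naming the permission that the route needs. The following is a minimal sketch using only the Python standard library. The `send` helper and its `permission` and `opener` parameters are hypothetical, and building the request URL and credentials is left to the caller.

```python
import urllib.error
import urllib.request


def send(request, permission, opener=urllib.request.urlopen):
    """Hypothetical helper: send a request and name the permission on HTTP 403."""
    try:
        with opener(request) as response:
            return response.read()
    except urllib.error.HTTPError as err:
        if err.code != 403:
            raise  # Other status codes pass through unchanged.
        # Assumption: the 403 comes from a missing IAM permission.
        raise PermissionError(
            f"HTTP 403 for {request.get_method()} {request.selector}: "
            f"check that the caller holds {permission}"
        ) from err
```

For example, pass `"messages.create"` as `permission` when the request is `POST /v1/messages`.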

## Service details

The following table describes the Google Cloud service for Claude Models on Google Cloud (Anthropic managed).

| Attribute | Value |
| ----- | ----- |
| **Service** | `claude.googleapis.com` |
| **Where permissions are checked** | A workspace or the Anthropic organization |
| **Audit log types** | Data Access, Admin Activity<br />To turn on Data Access logs, see [Monitoring and logging](https://platform.claude.com/docs/en/build-with-claude/claude-models-on-google-cloud/anthropic-managed#monitoring-and-logging). |

Grant roles on the Google Cloud project. For how projects, organizations, and workspaces relate, see [Workspaces](https://platform.claude.com/docs/en/build-with-claude/claude-models-on-google-cloud/anthropic-managed#workspaces).
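One way to grant a role on the project is `gcloud projects add-iam-policy-binding`. This sketch builds that command without running it. The `grant_command` helper, the project ID, and the service account are hypothetical placeholders.

```python
import shlex

CLAUDE_ROLES = {"roles/claude.viewer", "roles/claude.user", "roles/claude.admin"}


def grant_command(project_id, member, role):
    """Hypothetical helper: build a project-level role grant as an argument list."""
    if role not in CLAUDE_ROLES:
        raise ValueError(f"not a predefined Claude role: {role}")
    return [
        "gcloud", "projects", "add-iam-policy-binding", project_id,
        f"--member={member}",
        f"--role={role}",
    ]


# Placeholder project and service account; replace them with your own.
command = grant_command(
    "my-project",
    "serviceAccount:app@my-project.iam.gserviceaccount.com",
    "roles/claude.user",
)
print(shlex.join(command))
```

To run the command, pass the list to `subprocess.run(command, check=True)`. An argument list avoids shell quoting problems.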

This page writes permissions in the short form `resource.verb`, such as `messages.create`.

## Predefined roles

The following table lists the predefined roles for Claude Models on Google Cloud (Anthropic managed).

| Role | Display name | Permissions |
| ----- | ----- | ----- |
| `roles/claude.viewer` | Claude Viewer | Every `get` and `list` permission on workspace resources. |
| `roles/claude.user` | Claude User | Everything in `roles/claude.viewer`, plus every other permission on workspace resources.<br />For example, `messages.create`, `messages.countTokens`, and `environments.processWork`. |
| `roles/claude.admin` | Claude Admin | Everything in `roles/claude.user`, plus the permissions checked on your Anthropic organization.<br />For example, `externalKeys.*` and `usageAnalytics.list`. |

In the following tables, **Admin**, **User**, and **Viewer** stand for these three roles.
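Because each role includes the one before it, you can work out which roles grant a permission from its `resource.verb` name. This sketch models that rule. The `roles_granting` helper is hypothetical, and the set of organization-level resources is inferred from the Admin-only rows on this page.

```python
# Assumption: resources whose permissions are Admin-only on this page are the
# ones checked on the Anthropic organization.
ORG_RESOURCES = {
    "externalKeys",
    "complianceReviewCases",
    "complianceReviewNotices",
    "complianceReviewItems",
    "usageAnalytics",
    "costAnalytics",
}
READ_ONLY_VERBS = {"get", "list"}


def roles_granting(permission):
    """Hypothetical helper: list predefined roles, least privileged first."""
    resource, verb = permission.split(".")
    if resource in ORG_RESOURCES:
        # Organization-level permissions are Admin-only, even get and list.
        return ["roles/claude.admin"]
    if verb in READ_ONLY_VERBS:
        return ["roles/claude.viewer", "roles/claude.user", "roles/claude.admin"]
    return ["roles/claude.user", "roles/claude.admin"]


print(roles_granting("files.get")[0])            # roles/claude.viewer
print(roles_granting("messages.create")[0])      # roles/claude.user
print(roles_granting("usageAnalytics.list")[0])  # roles/claude.admin
```

The organization check comes first because `usageAnalytics.list` has a read-only verb but isn’t part of `roles/claude.viewer`.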

## Permissions

The following tables list 74 permissions across 118 routes.

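The `get` and `list` permissions are read-only. They don’t cover every `GET` route: `GET /v1/environments/{environment_id}/work/poll` needs `environments.processWork`.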

Unless a section says otherwise, each route’s audit log type is Data Access.

`roles/claude.viewer` can’t send messages or count tokens. Sending a message needs `messages.create`. Counting tokens needs `messages.countTokens`.

Some routes in the following tables might not be available to your organization. To check which features are available, see [Feature support](https://platform.claude.com/docs/en/build-with-claude/claude-models-on-google-cloud/anthropic-managed#feature-support).

### Messages

| Permission | Roles | Routes authorized |
| ----- | ----- | ----- |
| `messages.create` | Admin, User | `POST /v1/messages` |
| `messages.countTokens` | Admin, User | `POST /v1/messages/count_tokens` |

### Message batches

| Permission | Roles | Routes authorized |
| ----- | ----- | ----- |
| `messageBatches.create` | Admin, User | `POST /v1/messages/batches` |
| `messageBatches.get` | Admin, User, Viewer | `GET /v1/messages/batches/{message_batch_id}`<br />`GET /v1/messages/batches/{message_batch_id}/results` |
| `messageBatches.list` | Admin, User, Viewer | `GET /v1/messages/batches` |
| `messageBatches.delete` | Admin, User | `DELETE /v1/messages/batches/{message_batch_id}` |
| `messageBatches.cancel` | Admin, User | `POST /v1/messages/batches/{message_batch_id}/cancel` |

`roles/claude.viewer` can read batch results. `messageBatches.get` authorizes both reading a batch’s metadata and downloading its results.
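To find the permission for a concrete request, match its method and path against the route templates. This sketch does that for the message batch routes. The `permission_for` helper and the ID `batch_123` are hypothetical, and it assumes each `{placeholder}` matches exactly one path segment.

```python
import re

BATCH_ROUTES = [
    ("POST", "/v1/messages/batches", "messageBatches.create"),
    ("GET", "/v1/messages/batches", "messageBatches.list"),
    ("GET", "/v1/messages/batches/{message_batch_id}", "messageBatches.get"),
    ("GET", "/v1/messages/batches/{message_batch_id}/results", "messageBatches.get"),
    ("DELETE", "/v1/messages/batches/{message_batch_id}", "messageBatches.delete"),
    ("POST", "/v1/messages/batches/{message_batch_id}/cancel", "messageBatches.cancel"),
]


def permission_for(method, path):
    """Hypothetical helper: return the permission for a batch route, or None."""
    for route_method, template, permission in BATCH_ROUTES:
        # Assumption: each {placeholder} stands for one path segment.
        pattern = re.sub(r"\{[^}]+\}", "[^/]+", template)
        if method == route_method and re.fullmatch(pattern, path):
            return permission
    return None


# "batch_123" is a placeholder ID. Metadata and results share one permission.
print(permission_for("GET", "/v1/messages/batches/batch_123"))          # messageBatches.get
print(permission_for("GET", "/v1/messages/batches/batch_123/results"))  # messageBatches.get
```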

### Models

| Permission | Roles | Routes authorized |
| ----- | ----- | ----- |
| `models.get` | Admin, User, Viewer | `GET /v1/models/{model_id}` |
| `models.list` | Admin, User, Viewer | `GET /v1/models` |

### Files

| Permission | Roles | Routes authorized |
| ----- | ----- | ----- |
| `files.create` | Admin, User | `POST /v1/files` |
| `files.get` | Admin, User, Viewer | `GET /v1/files/{file_id}`<br />`GET /v1/files/{file_id}/content` |
| `files.list` | Admin, User, Viewer | `GET /v1/files` |
| `files.delete` | Admin, User | `DELETE /v1/files/{file_id}` |

`roles/claude.viewer` can download files. `files.get` authorizes both reading a file’s metadata and downloading its content.

### Skills

| Permission | Roles | Routes authorized |
| ----- | ----- | ----- |
| `skills.create` | Admin, User | `POST /v1/skills` |
| `skills.get` | Admin, User, Viewer | `GET /v1/skills/{skill_id}`<br />`GET /v1/skills/{skill_id}/versions`<br />`GET /v1/skills/{skill_id}/versions/{version}`<br />`GET /v1/skills/{skill_id}/versions/{version}/content` |
| `skills.list` | Admin, User, Viewer | `GET /v1/skills` |
| `skills.update` | Admin, User | `POST /v1/skills/{skill_id}/versions`<br />`DELETE /v1/skills/{skill_id}/versions/{version}` |
| `skills.delete` | Admin, User | `DELETE /v1/skills/{skill_id}` |

Creating or deleting a skill version needs `skills.update`, not `skills.create` or `skills.delete`.
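The distinction matters for a job that publishes a new version and removes an old one. This sketch checks such a job against the permissions a caller holds. The operation names and the `missing_permissions` helper are hypothetical.

```python
# Operation names are hypothetical labels; the permissions come from the table.
SKILL_OPERATIONS = {
    "create skill": "skills.create",
    "delete skill": "skills.delete",
    "create version": "skills.update",
    "delete version": "skills.update",
    "download version": "skills.get",
}


def missing_permissions(operations, held):
    """Hypothetical helper: list permissions the operations need but held lacks."""
    needed = {SKILL_OPERATIONS[operation] for operation in operations}
    return sorted(needed - set(held))


release = ["create version", "delete version"]
print(missing_permissions(release, {"skills.create", "skills.delete"}))  # ['skills.update']
```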

### Agents

| Permission | Roles | Routes authorized |
| ----- | ----- | ----- |
| `agents.create` | Admin, User | `POST /v1/agents` |
| `agents.get` | Admin, User, Viewer | `GET /v1/agents/{agent_id}`<br />`GET /v1/agents/{agent_id}/versions` |
| `agents.list` | Admin, User, Viewer | `GET /v1/agents` |
| `agents.update` | Admin, User | `POST /v1/agents/{agent_id}` |
| `agents.archive` | Admin, User | `POST /v1/agents/{agent_id}/archive` |

You can archive an agent but not delete it.

### Sessions

| Permission | Roles | Routes authorized |
| ----- | ----- | ----- |
| `sessions.create` | Admin, User | `POST /v1/sessions` |
| `sessions.get` | Admin, User, Viewer | `GET /v1/sessions/{session_id}`<br />`GET /v1/sessions/{session_id}/events`<br />`GET /v1/sessions/{session_id}/events/stream`<br />`GET /v1/sessions/{session_id}/resources`<br />`GET /v1/sessions/{session_id}/resources/{resource_id}`<br />`GET /v1/sessions/{session_id}/threads`<br />`GET /v1/sessions/{session_id}/threads/{thread_id}`<br />`GET /v1/sessions/{session_id}/threads/{thread_id}/events`<br />`GET /v1/sessions/{session_id}/threads/{thread_id}/stream` |
| `sessions.list` | Admin, User, Viewer | `GET /v1/sessions` |
| `sessions.update` | Admin, User | `POST /v1/sessions/{session_id}`<br />`POST /v1/sessions/{session_id}/events`<br />`POST /v1/sessions/{session_id}/resources`<br />`POST /v1/sessions/{session_id}/resources/{resource_id}`<br />`DELETE /v1/sessions/{session_id}/resources/{resource_id}` |
| `sessions.archive` | Admin, User | `POST /v1/sessions/{session_id}/archive`<br />`POST /v1/sessions/{session_id}/threads/{thread_id}/archive` |
| `sessions.delete` | Admin, User | `DELETE /v1/sessions/{session_id}` |

`sessions.get` authorizes reading the session, its event history and event stream, its resources, and its threads. As a result, `roles/claude.viewer` can read every session’s full event history.
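All three predefined roles include `sessions.get`, so it can be worth checking who holds them. This sketch scans a project IAM policy in the JSON shape that `gcloud projects get-iam-policy --format=json` prints. The `session_readers` helper and the sample members are hypothetical, and the scan ignores other roles and bindings inherited from a folder or organization.

```python
# Every predefined Claude role includes sessions.get.
ROLES_WITH_SESSIONS_GET = {
    "roles/claude.viewer",
    "roles/claude.user",
    "roles/claude.admin",
}


def session_readers(policy):
    """Hypothetical helper: list members bound to a role with sessions.get."""
    # Assumption: only this policy's predefined Claude role bindings matter.
    return sorted({
        member
        for binding in policy.get("bindings", [])
        if binding["role"] in ROLES_WITH_SESSIONS_GET
        for member in binding.get("members", [])
    })


# Placeholder policy for illustration.
policy = {
    "bindings": [
        {"role": "roles/claude.viewer", "members": ["group:auditors@example.com"]},
        {"role": "roles/claude.user", "members": ["user:dev@example.com"]},
        {"role": "roles/logging.viewer", "members": ["user:ops@example.com"]},
    ]
}
print(session_readers(policy))  # ['group:auditors@example.com', 'user:dev@example.com']
```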

Other session operations need the following permissions:

* Sending events: `sessions.update`
* Adding, changing, or removing session resources: `sessions.update`
* Archiving a thread: `sessions.archive`

### Environments

| Permission | Roles | Routes authorized |
| ----- | ----- | ----- |
| `environments.create` | Admin, User | `POST /v1/environments` |
| `environments.get` | Admin, User, Viewer | `GET /v1/environments/{environment_id}`<br />`GET /v1/environments/{environment_id}/work`<br />`GET /v1/environments/{environment_id}/work/stats`<br />`GET /v1/environments/{environment_id}/work/{work_id}` |
| `environments.list` | Admin, User, Viewer | `GET /v1/environments` |
| `environments.update` | Admin, User | `POST /v1/environments/{environment_id}` |
| `environments.archive` | Admin, User | `POST /v1/environments/{environment_id}/archive` |
| `environments.delete` | Admin, User | `DELETE /v1/environments/{environment_id}` |
| `environments.processWork` | Admin, User | `GET /v1/environments/{environment_id}/work/poll`<br />`POST /v1/environments/{environment_id}/work/{work_id}`<br />`POST /v1/environments/{environment_id}/work/{work_id}/ack`<br />`POST /v1/environments/{environment_id}/work/{work_id}/heartbeat`<br />`POST /v1/environments/{environment_id}/work/{work_id}/stop` |

`roles/claude.user` and `roles/claude.admin` include every permission that a [self-hosted sandbox](https://platform.claude.com/docs/en/managed-agents/self-hosted-sandboxes) worker needs. `environments.processWork` authorizes these worker actions:

* Polling for work
* Acknowledging work items
* Sending heartbeats for work items
* Stopping work items
* Updating work items

`environments.processWork` is separate from `environments.update`. Reading the work queue and its statistics needs only `environments.get`.

Besides `environments.processWork`, a worker needs other permissions to run a session. For example, it needs `sessions.get` to read the session and its events, `sessions.update` to send tool results, and `skills.get` to download the agent’s skills.
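The following sketch sorts the work routes by permission and collects what a worker needs. The `work_permission` helper and the IDs `env_1` and `work_1` are hypothetical. The session and skill permissions are only the examples named in this section, so the resulting set might not be complete.

```python
def work_permission(method, path):
    """Hypothetical helper: return the permission for an environment work route."""
    parts = path.strip("/").split("/")
    if parts[:2] != ["v1", "environments"] or parts[3:4] != ["work"]:
        raise ValueError(f"not a work route: {path}")
    tail = parts[4:]  # Segments after /work.
    if method == "GET":
        # Polling is a GET route but is a worker action, not a plain read.
        return "environments.processWork" if tail == ["poll"] else "environments.get"
    if method == "POST" and tail:
        return "environments.processWork"  # Update, ack, heartbeat, or stop.
    raise ValueError(f"unlisted route: {method} {path}")


# Placeholder IDs for one pass through a worker loop.
WORKER_CALLS = [
    ("GET", "/v1/environments/env_1/work/poll"),
    ("POST", "/v1/environments/env_1/work/work_1/ack"),
    ("POST", "/v1/environments/env_1/work/work_1/heartbeat"),
    ("POST", "/v1/environments/env_1/work/work_1/stop"),
]

# Assumption: the examples named in this section, not an exhaustive list.
SESSION_PERMISSIONS = {"sessions.get", "sessions.update", "skills.get"}

needed = {work_permission(m, p) for m, p in WORKER_CALLS} | SESSION_PERMISSIONS
print(sorted(needed))
```

The literal `poll` segment needs its own check because it also fits the `{work_id}` template, which maps to `environments.get`.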

### Vaults

| Permission | Roles | Routes authorized |
| ----- | ----- | ----- |
| `vaults.create` | Admin, User | `POST /v1/vaults` |
| `vaults.get` | Admin, User, Viewer | `GET /v1/vaults/{vault_id}`<br />`GET /v1/vaults/{vault_id}/credentials`<br />`GET /v1/vaults/{vault_id}/credentials/{credential_id}` |
| `vaults.list` | Admin, User, Viewer | `GET /v1/vaults` |
| `vaults.update` | Admin, User | `POST /v1/vaults/{vault_id}`<br />`POST /v1/vaults/{vault_id}/credentials`<br />`POST /v1/vaults/{vault_id}/credentials/{credential_id}`<br />`DELETE /v1/vaults/{vault_id}/credentials/{credential_id}` |
| `vaults.archive` | Admin, User | `POST /v1/vaults/{vault_id}/archive`<br />`POST /v1/vaults/{vault_id}/credentials/{credential_id}/archive` |
| `vaults.delete` | Admin, User | `DELETE /v1/vaults/{vault_id}` |
| `vaults.verify` | Admin, User | `POST /v1/vaults/{vault_id}/credentials/{credential_id}/mcp_oauth_validate` |

Credential operations need the following permissions:

* Creating, changing, or deleting a credential: `vaults.update`
* Archiving a credential: `vaults.archive`
* Listing or reading credentials: `vaults.get`
* Checking a stored MCP OAuth credential: `vaults.verify`

With `vaults.get`, `roles/claude.viewer` can list a vault’s credentials. Claude Models on Google Cloud (Anthropic managed) never returns a credential’s secret fields. To learn more, see [Authenticate with vaults](https://platform.claude.com/docs/en/managed-agents/vaults).

### Memory stores

| Permission | Roles | Routes authorized |
| ----- | ----- | ----- |
| `memoryStores.create` | Admin, User | `POST /v1/memory_stores` |
| `memoryStores.get` | Admin, User, Viewer | `GET /v1/memory_stores/{memory_store_id}`<br />`GET /v1/memory_stores/{memory_store_id}/memories`<br />`GET /v1/memory_stores/{memory_store_id}/memories/{memory_id}`<br />`GET /v1/memory_stores/{memory_store_id}/memory_versions`<br />`GET /v1/memory_stores/{memory_store_id}/memory_versions/{memory_version_id}` |
| `memoryStores.list` | Admin, User, Viewer | `GET /v1/memory_stores` |
| `memoryStores.update` | Admin, User | `POST /v1/memory_stores/{memory_store_id}`<br />`POST /v1/memory_stores/{memory_store_id}/memories`<br />`POST /v1/memory_stores/{memory_store_id}/memories/{memory_id}`<br />`DELETE /v1/memory_stores/{memory_store_id}/memories/{memory_id}`<br />`POST /v1/memory_stores/{memory_store_id}/memory_versions/{memory_version_id}/redact` |
| `memoryStores.archive` | Admin, User | `POST /v1/memory_stores/{memory_store_id}/archive` |
| `memoryStores.delete` | Admin, User | `DELETE /v1/memory_stores/{memory_store_id}` |

Memory store operations need the following permissions:

* Reading the store, its memories, or its version history: `memoryStores.get`
* Creating, changing, or deleting a memory: `memoryStores.update`
* Redacting a memory version: `memoryStores.update`
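Memory stores follow the same pattern as skills, sessions, and vaults: routes nested under a resource use that parent resource’s permissions. This sketch encodes the pattern as inferred from those four tables. The `nested_permission` helper and the IDs are hypothetical, and other resources, such as environments, don’t follow it.

```python
# URL collection name -> permission resource name.
RESOURCES = {
    "skills": "skills",
    "sessions": "sessions",
    "vaults": "vaults",
    "memory_stores": "memoryStores",
}
# POST actions that have their own verb instead of update.
ACTION_VERBS = {"archive": "archive", "mcp_oauth_validate": "verify"}


def nested_permission(method, path):
    """Hypothetical helper: permission for /v1/{collection}/{id}/... routes."""
    parts = path.strip("/").split("/")
    if len(parts) < 4 or parts[0] != "v1" or parts[1] not in RESOURCES:
        raise ValueError(f"not a nested route this sketch covers: {path}")
    if method == "GET":
        verb = "get"
    elif method == "POST" and parts[-1] in ACTION_VERBS:
        # Assumption: no resource ID equals an action name such as "archive".
        verb = ACTION_VERBS[parts[-1]]
    else:
        verb = "update"  # Creating, changing, deleting, or redacting a child.
    return f"{RESOURCES[parts[1]]}.{verb}"


# Placeholder IDs. Deleting a memory updates the store; it doesn't delete it.
print(nested_permission("DELETE", "/v1/memory_stores/s1/memories/m1"))  # memoryStores.update
```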

### Deployments

| Permission | Roles | Routes authorized |
| ----- | ----- | ----- |
| `deployments.create` | Admin, User | `POST /v1/deployments` |
| `deployments.get` | Admin, User, Viewer | `GET /v1/deployment_runs`<br />`GET /v1/deployment_runs/{deployment_run_id}`<br />`GET /v1/deployments/{deployment_id}` |
| `deployments.list` | Admin, User, Viewer | `GET /v1/deployments` |
| `deployments.update` | Admin, User | `POST /v1/deployments/{deployment_id}` |
| `deployments.archive` | Admin, User | `POST /v1/deployments/{deployment_id}/archive` |
| `deployments.run` | Admin, User | `POST /v1/deployments/{deployment_id}/run` |
| `deployments.pause` | Admin, User | `POST /v1/deployments/{deployment_id}/pause` |
| `deployments.unpause` | Admin, User | `POST /v1/deployments/{deployment_id}/unpause` |

Listing or reading deployment runs needs `deployments.get`, not `deployments.list`.

### Dreams

| Permission | Roles | Routes authorized |
| ----- | ----- | ----- |
| `dreams.create` | Admin, User | `POST /v1/dreams` |
| `dreams.get` | Admin, User, Viewer | `GET /v1/dreams/{dream_id}` |
| `dreams.list` | Admin, User, Viewer | `GET /v1/dreams` |
| `dreams.archive` | Admin, User | `POST /v1/dreams/{dream_id}/archive` |
| `dreams.cancel` | Admin, User | `POST /v1/dreams/{dream_id}/cancel` |

Dreams is a research preview feature. To request access, see [Dreams](https://platform.claude.com/docs/en/managed-agents/dreams).

### Encryption keys

Google Cloud records the following routes in Admin Activity audit logs.

| Permission | Roles | Routes authorized |
| ----- | ----- | ----- |
| `externalKeys.create` | Admin | `POST /v1/organizations/external_keys` |
| `externalKeys.get` | Admin | `GET /v1/organizations/external_keys/{external_key_id}` |
| `externalKeys.list` | Admin | `GET /v1/organizations/external_keys` |
| `externalKeys.update` | Admin | `POST /v1/organizations/external_keys/{external_key_id}` |
| `externalKeys.delete` | Admin | `DELETE /v1/organizations/external_keys/{external_key_id}` |

These permissions manage your organization’s encryption key registrations. Of the three predefined roles, only `roles/claude.admin` includes them.
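To review calls to these routes, you can query the Admin Activity log in Cloud Logging. This sketch builds a filter from the standard Cloud Audit Logs log names. It assumes that entries are written to the project and use `claude.googleapis.com` as `protoPayload.serviceName`. The `audit_filter` helper and the project ID are hypothetical.

```python
# Standard Cloud Audit Logs log IDs for the two log types on this page.
LOG_IDS = {"Admin Activity": "activity", "Data Access": "data_access"}


def audit_filter(project_id, log_type):
    """Hypothetical helper: build a Cloud Logging filter for Claude audit logs."""
    log_name = (
        f"projects/{project_id}/logs/"
        f"cloudaudit.googleapis.com%2F{LOG_IDS[log_type]}"
    )
    # Assumption: entries report claude.googleapis.com as the service name.
    return f'logName="{log_name}" AND protoPayload.serviceName="claude.googleapis.com"'


# "my-project" is a placeholder project ID.
print(audit_filter("my-project", "Admin Activity"))
```

You can paste the filter into Logs Explorer or pass it to `gcloud logging read`.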

### Compliance

These permissions authorize the [Safety Cases API](https://platform.claude.com/docs/en/manage-claude/enterprise-frontier-safeguards/safety-cases-api?cloud=gcp#get-access) for every workspace in your organization. Of the three predefined roles, only `roles/claude.admin` includes them.

| Permission | Roles | Routes authorized |
| ----- | ----- | ----- |
| `complianceReviewCases.get` | Admin | `GET /v1/compliance/review/cases/{id}` |
| `complianceReviewCases.list` | Admin | `GET /v1/compliance/review/cases` |
| `complianceReviewCases.update` | Admin | `POST /v1/compliance/review/cases/{id}/respond` |
| `complianceReviewNotices.list` | Admin | `GET /v1/compliance/review/notices` |
| `complianceReviewItems.get` | Admin | `GET /v1/compliance/review/items/{id}` |

`complianceReviewItems.get` authorizes reading the prompts and responses of flagged messages. `complianceReviewCases.update` authorizes responding to a Safety Case, which closes it.

Google Cloud records the `respond` route in Admin Activity audit logs. It records the read routes in Data Access logs, which are off by default. To turn them on, see [Monitoring and logging](https://platform.claude.com/docs/en/build-with-claude/claude-models-on-google-cloud/anthropic-managed#monitoring-and-logging).
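In Google Cloud, the `auditConfigs` section of an IAM policy controls Data Access logs. This sketch adds an entry for `claude.googleapis.com` to a policy that you have already fetched as JSON. The `with_data_access_logs` helper is hypothetical. It turns on all three Data Access log types, because this page doesn’t say which type each read route uses.

```python
import copy

SERVICE = "claude.googleapis.com"
# Assumption: enable every Data Access log type so no read route is missed.
LOG_TYPES = ("ADMIN_READ", "DATA_READ", "DATA_WRITE")


def with_data_access_logs(policy):
    """Hypothetical helper: return a policy copy with Data Access logs enabled."""
    updated = copy.deepcopy(policy)  # Keeps bindings and etag; input is unchanged.
    configs = updated.setdefault("auditConfigs", [])
    entry = next((c for c in configs if c.get("service") == SERVICE), None)
    if entry is None:
        entry = {"service": SERVICE}
        configs.append(entry)
    log_configs = entry.setdefault("auditLogConfigs", [])
    present = {c["logType"] for c in log_configs}
    # Add only missing types so existing entries and exemptions are preserved.
    log_configs.extend({"logType": t} for t in LOG_TYPES if t not in present)
    return updated


# Placeholder policy for illustration.
policy = {"bindings": [], "etag": "placeholder-etag"}
print(with_data_access_logs(policy)["auditConfigs"])
```

Setting a policy replaces it, so start from the current policy and keep its `etag` to guard against overwriting a concurrent change.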

### Usage reports

| Permission | Roles | Routes authorized |
| ----- | ----- | ----- |
| `usageAnalytics.list` | Admin | `GET /v1/organizations/usage_report/messages`<br />`GET /v1/organizations/analytics/usage` |
| `costAnalytics.list` | Admin | `GET /v1/organizations/analytics/cost` |

Of the three predefined roles, only `roles/claude.admin` includes `usageAnalytics.list` and `costAnalytics.list`.

## See also

* [Claude Models on Google Cloud (Anthropic managed)](https://platform.claude.com/docs/en/build-with-claude/claude-models-on-google-cloud/anthropic-managed)
* [IAM roles](https://platform.claude.com/docs/en/build-with-claude/claude-models-on-google-cloud/anthropic-managed#iam-roles)
* [Monitoring and logging](https://platform.claude.com/docs/en/build-with-claude/claude-models-on-google-cloud/anthropic-managed#monitoring-and-logging)