---
title: IP addresses
url: https://platform.claude.com/docs/en/api/ip-addresses
description: Anthropic services use fixed IP addresses for outbound and inbound connections. These addresses don't change without notice. Some traffic uses other addresses.
---

This page groups Anthropic’s IP addresses by traffic direction, as seen from Anthropic’s side:

* **[Outbound IP addresses](https://platform.claude.com/docs/en/api/ip-addresses#outbound-ip-addresses):** Anthropic connects to your systems, such as an MCP server, from these addresses.
* **[Inbound IP addresses](https://platform.claude.com/docs/en/api/ip-addresses#inbound-ip-addresses):** Your network connects to these addresses to reach the Claude API, Claude Console, and claude.ai (including Team and Enterprise plans).

If you use Claude Models on Google Cloud (Anthropic managed) or Claude Platform on AWS, your API requests go to the cloud provider’s endpoint. See [Cloud platforms](https://platform.claude.com/docs/en/api/ip-addresses#cloud-platforms).

This page also lists [phased-out outbound addresses](https://platform.claude.com/docs/en/api/ip-addresses#phased-out-ip-addresses) to remove from your firewall or IP allowlist.

## Outbound IP addresses

Anthropic sends requests to your systems, such as tool calls to your MCP server, from these fixed IP addresses. On your network, these requests are incoming traffic. You need to allow these addresses only if your firewall or an IP allowlist restricts connections from Anthropic services, such as MCP connectors. Otherwise, you don’t need to change anything.

To allow connections from your network to the Claude API, Claude Console, or claude.ai, see [Inbound IP addresses](https://platform.claude.com/docs/en/api/ip-addresses#inbound-ip-addresses) instead.

All Anthropic customers share these outbound addresses. A request from them shows that it came through Anthropic, not which customer sent it, so don’t use them as your only access control.

On Claude Platform on AWS, [OpenTelemetry trace deliveries](https://platform.claude.com/docs/en/manage-claude/opentelemetry/api#delivery-and-health) come from addresses that aren’t listed on this page and can change.

### IPv4

```text wrap
160.79.104.0/21
153.61.208.0/20
```

Don’t identify requests from Anthropic by their TLS fingerprint, such as JA3 or JA4. A software update on Anthropic’s side can change the fingerprint at any time.
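
Because all customers share these addresses, a source-address check works best as one layer alongside a credential. The following is a minimal sketch of that pattern, not an official implementation. The `is_authorized` function and the shared-token scheme are hypothetical, and it assumes `source_ip` is the real client address rather than the address of a proxy or load balancer in front of your server.

```python
import hmac
from ipaddress import ip_address, ip_network

# Outbound IPv4 ranges listed on this page.
ANTHROPIC_OUTBOUND = [
    ip_network("160.79.104.0/21"),
    ip_network("153.61.208.0/20"),
]


def is_authorized(source_ip: str, token: str, expected_token: str) -> bool:
    """Hypothetical check: require a listed source address and a valid token."""
    address = ip_address(source_ip)
    # The address shows only that the request came through Anthropic.
    from_anthropic = any(address in network for network in ANTHROPIC_OUTBOUND)
    # Assumption: a shared token identifies the caller. compare_digest is
    # designed to resist timing attacks.
    token_ok = hmac.compare_digest(token.encode(), expected_token.encode())
    return from_anthropic and token_ok


print(is_authorized("160.79.105.7", "secret", "secret"))  # True
print(is_authorized("160.79.105.7", "wrong", "secret"))  # False
print(is_authorized("203.0.113.5", "secret", "secret"))  # False
```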

### Which traffic uses which range

`160.79.104.0/21` carries a mix of traffic. `153.61.208.0/20` splits into two smaller ranges, `153.61.208.0/21` and `153.61.216.0/21`. A rule for the `/20` covers both. A rule for `160.79.104.0/21` alone covers neither.
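
You can check this range arithmetic with Python’s standard `ipaddress` module. In this small sketch, the ranges come from this page and the variable names are illustrative.

```python
from ipaddress import ip_network

# Illustrative names for the two outbound ranges.
wide = ip_network("153.61.208.0/20")
mixed = ip_network("160.79.104.0/21")

# Adding one bit to the prefix splits the /20 into two /21 ranges.
halves = [str(subnet) for subnet in wide.subnets(prefixlen_diff=1)]
print(halves)  # ['153.61.208.0/21', '153.61.216.0/21']

# The two outbound ranges share no addresses, so each needs its own rule.
print(mixed.overlaps(wide))  # False
```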

Each kind of traffic can come from either range listed for it.

* **From `160.79.104.0/21` or `153.61.216.0/21`:**

  * Git hosts
  * Connectors
  * Webhooks
  * Inference hooks
  * Encryption key services
  * Identity federation
  * OpenTelemetry trace deliveries
  * Claude Tag’s connected services

* **From `160.79.104.0/21` or `153.61.208.0/21`:**

  * File downloads

This list doesn’t cover every kind of traffic.
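
If you want narrower rules, you can derive them from the traffic you expect. The following sketch encodes a few entries from the list and merges adjacent ranges. The dictionary keys, constant names, and `rules_for` function are hypothetical.

```python
from ipaddress import collapse_addresses, ip_network

# Hypothetical names for the ranges listed on this page.
MIXED = ip_network("160.79.104.0/21")
LOWER_HALF = ip_network("153.61.208.0/21")
UPPER_HALF = ip_network("153.61.216.0/21")

# Each kind of traffic can come from either range, so both are needed.
# The keys are hypothetical labels for a subset of the list.
RANGES_BY_TRAFFIC = {
    "connectors": (MIXED, UPPER_HALF),
    "webhooks": (MIXED, UPPER_HALF),
    "file_downloads": (MIXED, LOWER_HALF),
}


def rules_for(*kinds: str) -> list:
    """Return the merged CIDR ranges that cover the given kinds of traffic."""
    needed = {network for kind in kinds for network in RANGES_BY_TRAFFIC[kind]}
    # collapse_addresses merges the two adjacent /21 halves into the /20.
    return [str(network) for network in collapse_addresses(needed)]


print(rules_for("webhooks"))  # ['153.61.216.0/21', '160.79.104.0/21']
print(rules_for("webhooks", "file_downloads"))  # ['153.61.208.0/20', '160.79.104.0/21']
```

Because the list isn’t complete, allowing both full outbound ranges is often the simpler choice.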

Claude’s hosted browser uses the addresses listed under `Claude-Agent` at [claude.com/.well-known/sail](https://claude.com/.well-known/sail), which can change over time. For details, see [how Anthropic-hosted browsers identify themselves](https://support.claude.com/en/articles/18234133-how-do-anthropic-hosted-browsers-identify-themselves-when-they-browse-the-web-on-a-user-s-behalf).

On Claude Platform on AWS and some other clouds and regions, some outbound requests come from addresses that aren’t listed on this page and can change.

## Inbound IP addresses

To reach the Claude API, Claude Console, and claude.ai (including Team and Enterprise plans), your network connects to these IP addresses. If your network restricts outgoing traffic, allow connections to these addresses.

Claude Console and claude.ai also load resources from other hosts that these addresses don’t cover. For example, sign-in loads a browser check from hCaptcha and can fail if the check is blocked. To let the check load, also allow `hcaptcha.com` and `*.hcaptcha.com`.
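
The following sketch suggests why both entries matter, assuming your firewall or proxy matches hostnames with shell-style wildcards (check your product’s rules, which may differ). The `host_allowed` function and the `example.hcaptcha.com` subdomain are hypothetical.

```python
from fnmatch import fnmatchcase


def host_allowed(host: str, patterns: list) -> bool:
    """Hypothetical hostname filter. Assumes shell-style wildcard matching."""
    # Hostnames are case-insensitive, so normalize before matching.
    return any(fnmatchcase(host.lower(), pattern) for pattern in patterns)


# The wildcard matches subdomains (hypothetical example) but not the bare domain.
print(host_allowed("example.hcaptcha.com", ["*.hcaptcha.com"]))  # True
print(host_allowed("hcaptcha.com", ["*.hcaptcha.com"]))  # False
print(host_allowed("hcaptcha.com", ["hcaptcha.com", "*.hcaptcha.com"]))  # True
```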

If you use Claude Models on Google Cloud (Anthropic managed) or Claude Platform on AWS, these addresses don’t apply to your API requests. See the [Cloud platforms](https://platform.claude.com/docs/en/api/ip-addresses#cloud-platforms) section.

### IPv4

```text wrap
160.79.104.0/23
153.61.224.0/22
```

The inbound range `160.79.104.0/23` is part of the outbound range `160.79.104.0/21`. This overlap is intended, but a firewall rule for one direction doesn’t cover the other.
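
The following sketch models that point with a simplified rule set. It assumes each rule applies to new connections in one direction on your network. The `ingress` and `egress` labels and the `allowed` function are hypothetical and don’t represent any firewall’s syntax.

```python
from ipaddress import ip_address, ip_network

inbound = ip_network("160.79.104.0/23")
outbound = ip_network("160.79.104.0/21")
print(inbound.subnet_of(outbound))  # True


def allowed(rules: list, direction: str, remote_ip: str) -> bool:
    """Hypothetical model: a rule must match both direction and remote address."""
    address = ip_address(remote_ip)
    return any(d == direction and address in network for d, network in rules)


# Only an ingress rule exists: Anthropic can connect to your systems.
rules = [("ingress", outbound)]
print(allowed(rules, "ingress", "160.79.104.10"))  # True

# Your network still can't open a connection to the same address.
print(allowed(rules, "egress", "160.79.104.10"))  # False
```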

### IPv6

```text wrap
2607:6bc0::/48
```
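
To see whether these ranges cover a host you connect to, you can resolve the host and compare the results. This is a minimal sketch: the function names are hypothetical, and it assumes HTTPS on port 443.

```python
import socket
from ipaddress import ip_address, ip_network

# Inbound IPv4 and IPv6 ranges listed on this page.
ANTHROPIC_INBOUND = [
    ip_network("160.79.104.0/23"),
    ip_network("153.61.224.0/22"),
    ip_network("2607:6bc0::/48"),
]


def is_inbound(ip: str) -> bool:
    """Hypothetical helper: return True if the address is in a listed range."""
    address = ip_address(ip)
    return any(address in network for network in ANTHROPIC_INBOUND)


def uncovered_addresses(host: str) -> list:
    """Hypothetical helper: resolve host and return addresses outside the ranges."""
    # Assumption: the connection uses HTTPS over TCP port 443.
    results = socket.getaddrinfo(host, 443, proto=socket.IPPROTO_TCP)
    # The fifth item is the socket address, and its first field is the IP.
    resolved = {result[4][0] for result in results}
    return sorted(ip for ip in resolved if not is_inbound(ip))


print(is_inbound("2607:6bc0::10"))  # True
print(is_inbound("160.79.106.1"))  # False
```

Call `uncovered_addresses` with the hostname your client uses. An empty list means every address it currently resolves to falls inside the listed ranges.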

## Cloud platforms

On the following platforms, your API requests go to the cloud provider’s endpoint, not to Anthropic’s inbound IP addresses:

* **[Claude Platform on AWS](https://platform.claude.com/docs/en/build-with-claude/claude-platform-on-aws):** The endpoint (`aws-external-anthropic.{region}.api.aws`) resolves to [AWS IP address ranges](https://docs.aws.amazon.com/vpc/latest/userguide/aws-ip-ranges.html). Replace `{region}` with your workspace’s AWS region (see [Workspace scoping](https://platform.claude.com/docs/en/build-with-claude/claude-platform-on-aws#workspace-scoping)).
* **[Claude Models on Google Cloud (Anthropic managed)](https://platform.claude.com/docs/en/build-with-claude/claude-models-on-google-cloud/anthropic-managed):** Requests go to Google Cloud’s gateway at `claude.googleapis.com`, which forwards them to Anthropic.
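
The following sketch shows which host your network would need to reach on each platform. The hostnames come from this page. The `endpoint_host` function, the platform labels, and the `us-east-1` region are hypothetical, so use your own workspace’s region.

```python
def endpoint_host(platform: str, region: str = "") -> str:
    """Hypothetical helper: return the API host for a cloud platform."""
    if platform == "aws":
        # The AWS endpoint depends on the workspace's region.
        if not region:
            raise ValueError("region is required for Claude Platform on AWS")
        return f"aws-external-anthropic.{region}.api.aws"
    if platform == "google-cloud":
        # Google Cloud's gateway forwards requests to Anthropic.
        return "claude.googleapis.com"
    raise ValueError(f"unknown platform: {platform}")


# us-east-1 is a hypothetical example region.
print(endpoint_host("aws", "us-east-1"))  # aws-external-anthropic.us-east-1.api.aws
print(endpoint_host("google-cloud"))  # claude.googleapis.com
```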

## Phased-out IP addresses

Anthropic no longer uses the following outbound IP addresses. If you allowlisted them, remove them from your firewall rules or IP allowlist.

```text wrap
34.162.46.92/32
34.162.102.82/32
34.162.136.91/32
34.162.142.92/32
34.162.183.95/32
```
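
One way to find stale entries is to compare your allowlist against these addresses. This minimal sketch assumes you can export the allowlist as IP or CIDR strings. The `stale_entries` function and the sample allowlist are hypothetical.

```python
from ipaddress import ip_network

# Phased-out outbound addresses listed on this page.
PHASED_OUT = [
    ip_network(cidr)
    for cidr in (
        "34.162.46.92/32",
        "34.162.102.82/32",
        "34.162.136.91/32",
        "34.162.142.92/32",
        "34.162.183.95/32",
    )
]


def stale_entries(allowlist: list) -> list:
    """Hypothetical helper: return entries that include a phased-out address."""
    # strict=False accepts entries with host bits set, such as 10.0.0.1/24.
    return [
        entry
        for entry in allowlist
        if any(ip_network(entry, strict=False).overlaps(old) for old in PHASED_OUT)
    ]


# Hypothetical allowlist.
sample = ["160.79.104.0/21", "34.162.46.92", "153.61.208.0/20"]
print(stale_entries(sample))  # ['34.162.46.92']
```

The overlap test also flags broader ranges that contain a phased-out address. Review those before removing them, because they might exist for another purpose.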