---
title: Migrating to API version 2026-10-21
url: https://platform.claude.com/docs/en/api/migration-2026-10-21
description: "Upgrade a Claude API integration from API version 2023-06-01 to 2026-10-21: the SDK version to install and the code changes to make."
---

This guide lists the code changes for moving from API version `2023-06-01` to `2026-10-21`. The [upgrade steps](https://platform.claude.com/docs/en/api/migration-2026-10-21#migration-checklist) say what to do, in order.

The easiest way to upgrade your code is to run this command:

```text
/claude-api api-version
```

## Upgrade steps

<Steps>
  <Step title="Switch to 2026-10-21">
    If you use an SDK, your requests use the API version that was current when your SDK’s major version was released. The versions shown for your language are the first to use `2026-10-21`, so upgrade to them. If you call the API without an SDK, set the `anthropic-version` header to `2026-10-21`.

    <Tabs>
      <Tab title="cURL">
        Set the `anthropic-version` header to `2026-10-21`:

        ```bash
        curl https://api.anthropic.com/v1/messages \
          -H "x-api-key: $ANTHROPIC_API_KEY" \
          -H "anthropic-version: 2026-10-21" \
          -H "content-type: application/json" \
          -d '{
            "model": "claude-opus-5-6",
            "max_tokens": 1024,
            "messages": [{"role": "user", "content": "Hello, Claude"}]
          }'
        ```
      </Tab>

      <Tab title="CLI">
        Upgrade the `ant` CLI to version 2.0.0. The Homebrew command and the release downloads stay the same.

        Go requires the path of a module at major version 2 or later to end in that version, so the CLI’s module path is now `github.com/anthropics/anthropic-cli/v2`. If you install with `go install`, add `/v2` to the path:

        ```bash
        # Before
        go install 'github.com/anthropics/anthropic-cli/cmd/ant@latest'

        # After
        go install 'github.com/anthropics/anthropic-cli/v2/cmd/ant@latest'
        ```

        The old path keeps installing the latest v1 release, with no error or warning.
      </Tab>

      <Tab title="Python">
        Upgrade the `anthropic` package to version 2.0.0.
      </Tab>

      <Tab title="TypeScript">
        Upgrade the `@anthropic-ai/sdk` package to version 1.0.0.

        The v1 releases of `@anthropic-ai/bedrock-sdk`, `@anthropic-ai/vertex-sdk`, `@anthropic-ai/foundry-sdk`, `@anthropic-ai/aws-sdk`, and `@anthropic-ai/google-cloud-sdk` need v1 of `@anthropic-ai/sdk`, and their earlier releases need a version below 1. If you use one of these packages, move it to v1 in the same upgrade. Otherwise, your package manager installs a second, older copy of `@anthropic-ai/sdk` for it.
      </Tab>

      <Tab title="C#">
        Upgrade the `Anthropic` package to version 13.0.0.

        The 1.0.0 releases of `Anthropic.Bedrock`, `Anthropic.Vertex`, `Anthropic.Foundry`, `Anthropic.Aws`, `Anthropic.GoogleCloud`, and `Anthropic.Mcp` need version 13.0.0 of `Anthropic`. If you use one of these packages, move it to 1.0.0 in the same upgrade. An earlier version still installs next to 13.0.0, but it can fail at run time.
      </Tab>

      <Tab title="Go">
        Upgrade to version 2.0.0 of the Go SDK, whose module path is `github.com/anthropics/anthropic-sdk-go/v2`. A new major version of a Go module has a new import path, so change each import of `github.com/anthropics/anthropic-sdk-go`, and of its packages such as `github.com/anthropics/anthropic-sdk-go/option`, to start with `github.com/anthropics/anthropic-sdk-go/v2`. Then run `go get github.com/anthropics/anthropic-sdk-go/v2`.
      </Tab>

      <Tab title="Java">
        Upgrade the `com.anthropic:anthropic-java` artifact to version 3.0.0.

        The 3.0.0 releases of `anthropic-java-bedrock`, `anthropic-java-vertex`, `anthropic-java-aws`, `anthropic-java-foundry`, `anthropic-java-google-cloud`, and `anthropic-java-mcp` are the ones that match `anthropic-java` 3.0.0. If you use one of these artifacts, move it to 3.0.0 in the same upgrade.
      </Tab>

      <Tab title="PHP">
        Run `composer require "anthropic-ai/sdk"` to upgrade the package to version 1.0.0. `composer update` alone stays within your current version constraint.
      </Tab>

      <Tab title="Ruby">
        Upgrade the `anthropic` gem to version 2.0.0.
      </Tab>
    </Tabs>

    <Warning>
      On Amazon Bedrock, `2026-10-21` is available only for Claude 4.7 and later models. If you call a model numbered 4.6 or lower on Bedrock (see [Claude on Amazon Bedrock (`bedrock-runtime`)](https://platform.claude.com/docs/en/build-with-claude/claude-on-amazon-bedrock-legacy)), keep those calls on the API version they use today: stay on your current SDK version or, if you set the API version yourself, keep sending the same one. To move those calls to `2026-10-21`, first switch them to a Claude 4.7 or later model.
    </Warning>

    Release the upgrade together with your fixes from the next step.
  </Step>

  <Step title="Update your code for the breaking changes">
    Go through the [breaking changes](https://platform.claude.com/docs/en/api/migration-2026-10-21#breaking-changes), and update your code for each one that affects you. Also make the [code changes that the new SDK or CLI version needs](https://platform.claude.com/docs/en/api/migration-2026-10-21#sdk-changes).
  </Step>

  <Step title="Test against 2026-10-21">
    Test your integration against `2026-10-21` before you release.
  </Step>
</Steps>
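
If you set the API version yourself and call models both on and off Amazon Bedrock, the Bedrock exception in the first step comes down to one condition. The following is a minimal sketch: `pick_api_version` is a hypothetical helper, and it assumes you already know each model’s version number, such as 4 and 6 for a 4.6 model.

```python
NEW_VERSION = "2026-10-21"


def pick_api_version(
    on_bedrock: bool, major: int, minor: int, current_version: str
) -> str:
    """Hypothetical helper: return the API version to send for one call."""
    # On Bedrock, models numbered 4.6 or lower keep the version they use today.
    if on_bedrock and (major, minor) < (4, 7):
        return current_version
    return NEW_VERSION


# "my-current-version" is a placeholder for the value you send today.
print(pick_api_version(True, 4, 6, "my-current-version"))  # my-current-version
print(pick_api_version(True, 4, 7, "my-current-version"))  # 2026-10-21
```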

## Breaking changes

### Messages API

These changes apply to requests to the Messages API (`POST /v1/messages`), to [token counting](https://platform.claude.com/docs/en/build-with-claude/token-counting), and to each request in a [Message Batch](https://platform.claude.com/docs/en/build-with-claude/batch-processing) created with `2026-10-21`.

#### Document blocks in assistant messages return an error

Affects you if you send `document` blocks directly in `assistant` messages.

In `2026-10-21`, a request that places a `document` block directly in an `assistant` message returns a 400 error. Send documents in `user` messages instead. A document nested inside another block, such as a web fetch tool result that Claude returned, is still accepted.
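
To find the affected blocks in a stored conversation before you send it, you can check the top level of each `assistant` message. This is a minimal sketch that assumes your messages are plain dicts; `find_assistant_documents` is a hypothetical helper, not part of the SDK.

```python
def find_assistant_documents(messages: list[dict]) -> list[tuple[int, int]]:
    """Hypothetical helper: return (message index, block index) per offending block."""
    found = []
    for i, message in enumerate(messages):
        content = message.get("content")
        # String content has no blocks, and only assistant messages are affected.
        if message["role"] != "assistant" or not isinstance(content, list):
            continue
        for j, block in enumerate(content):
            # Top level only: documents nested in other blocks are still accepted.
            if block.get("type") == "document":
                found.append((i, j))
    return found


# Example data for illustration.
document = {
    "type": "document",
    "source": {"type": "text", "media_type": "text/plain", "data": "Notes"},
}
messages = [
    {"role": "user", "content": [document]},
    {"role": "assistant", "content": [{"type": "text", "text": "Here:"}, document]},
]
print(find_assistant_documents(messages))  # [(1, 1)]
```

The sketch reports the blocks instead of moving them, because which `user` message a document belongs in depends on your conversation.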

#### Citations in user messages return an error

Affects you if you send `citations` on `text` blocks in `user` messages, including inside `search_result` blocks.

In `2026-10-21`, a request that sends a `text` block with a non-empty `citations` array in a `user` message returns a 400 error. Remove `citations` from those blocks. Citations on `text` blocks in `assistant` messages, such as Claude’s earlier replies that you send back, are still accepted, and so is the `"citations": {"enabled": true}` setting on documents and search results.
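
One way to remove those citations is to walk the blocks of each `user` message. The following is a minimal sketch that assumes your messages are plain dicts and that nested blocks, such as the ones in a `search_result`, sit in a `content` list. The helper names are hypothetical.

```python
import copy


def _strip_text_citations(content: object) -> None:
    """Hypothetical helper: remove `citations` from text blocks, in place."""
    if not isinstance(content, list):
        return  # String content has no blocks.
    for block in content:
        if block.get("type") == "text":
            block.pop("citations", None)
        else:
            # Assumes nested blocks are in `content`. The outer block's own
            # {"enabled": True} setting is left as it is.
            _strip_text_citations(block.get("content"))


def strip_user_citations(messages: list[dict]) -> list[dict]:
    """Hypothetical helper: return a copy with user-side text citations removed."""
    cleaned = copy.deepcopy(messages)
    for message in cleaned:
        if message["role"] == "user":  # Assistant citations are still accepted.
            _strip_text_citations(message.get("content"))
    return cleaned
```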

#### Sampling parameters are removed

Affects you if you send `temperature`, `top_p`, or `top_k` in Messages requests or Message Batch requests.

In `2026-10-21`, a request that sends `temperature`, `top_p`, or `top_k` returns a 400 error, even at the parameter’s default value.

Remove the three parameters from your requests. The latest major versions of the SDKs and the CLI no longer have them.

Without these parameters, a request samples with their default values, including a `temperature` of 1.0, just like a `2023-06-01` request that leaves them out. Models that already accept only the defaults, such as Claude 4.7 and later models, sample as before. On models that accept other values, such as Claude Sonnet 4.6, a request that lowered `temperature` for more consistent output loses that effect, and no other setting replaces it. If a request relies on a non-default value, either accept the default and stop sending the parameter, or keep that request on `2023-06-01`.
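
If you build request bodies yourself, you can drop the three parameters in one place and flag the requests whose `temperature` would change. This is a minimal sketch with hypothetical helper names. It assumes that each Message Batch request is a dict that holds its Messages parameters under `params`.

```python
REMOVED_PARAMS = ("temperature", "top_p", "top_k")


def drop_sampling_params(params: dict) -> dict:
    """Hypothetical helper: return a copy of a request body without the three keys."""
    return {key: value for key, value in params.items() if key not in REMOVED_PARAMS}


def drop_from_batch(requests: list[dict]) -> list[dict]:
    """Hypothetical helper: clean each batch request (assumes a `params` key)."""
    return [
        {**request, "params": drop_sampling_params(request["params"])}
        for request in requests
    ]


def changes_temperature(params: dict) -> bool:
    """Hypothetical helper: True if the request sets a temperature other than 1.0."""
    return params.get("temperature", 1.0) != 1.0


body = {"max_tokens": 1024, "temperature": 0.2, "top_k": 5}
print(changes_temperature(body))   # True
print(drop_sampling_params(body))  # {'max_tokens': 1024}
```

Running the `temperature` check first shows you which requests to review before you remove the parameter.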

### Admin API and Claude Enterprise Analytics API

Affects you if your code reads the Admin API or Claude Enterprise Analytics API response fields in the following tables.

In `2026-10-21`, responses from the Admin API and the [Claude Enterprise Analytics API](https://platform.claude.com/docs/en/manage-claude/analytics-api) no longer include the old names of renamed fields. Use the new names instead.

Admin API:

| Endpoints | Old name | New name |
| ----- | ----- | ----- |
| [RBAC groups](https://platform.claude.com/docs/en/api/beta/organization/rbac_groups/list): create, list, retrieve, and update | `roles` | `role_ids` |
| [RBAC group members](https://platform.claude.com/docs/en/api/beta/organization/rbac_groups/members/list): list and add, and the response to [removing a member](https://platform.claude.com/docs/en/api/beta/organization/rbac_groups/members/remove) | `group_id` | `rbac_group_id` |
| [RBAC roles](https://platform.claude.com/docs/en/api/beta/organization/rbac_roles/list): list and retrieve | `name` | `display_name` |
| [Organization](https://platform.claude.com/docs/en/api/organization/rate_limits/list) and [workspace](https://platform.claude.com/docs/en/api/organization/workspaces/rate_limits/list) rate limits: list, and the response to [setting a workspace’s rate limits](https://platform.claude.com/docs/en/api/organization/workspaces/rate_limits/update) | `group_type` | `group.type` |
| [API keys](https://platform.claude.com/docs/en/api/organization/api_keys/list): list, retrieve, and update | `workspace_id` | `scope` (different values; see [`workspace_id` on API keys](https://platform.claude.com/docs/en/api/migration-2026-10-21#api-key-workspace-id)) |

Claude Enterprise Analytics API:

| Endpoints | Old name | New name |
| ----- | ----- | ----- |
| Per-user [usage](https://platform.claude.com/docs/en/api/beta/organization/analytics/user_usage_report/list) and [cost](https://platform.claude.com/docs/en/api/beta/organization/analytics/user_cost_report/list) reports | `actor.email` | `actor.email_address` |
| [Activity summaries](https://platform.claude.com/docs/en/api/beta/organization/analytics/summaries/list) | `summaries` | `data` |

The `group_type` query parameter on the rate-limit list endpoints and the `workspace_id` filter on the API key list endpoint are unchanged.
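
If your code also reads responses that you stored under the old names, it can try the new name first and fall back to the old one. The following is a minimal sketch that assumes parsed JSON dicts; `read_renamed` is a hypothetical helper and the sample values are placeholders. It does not suit `workspace_id` on API keys, because `scope` holds different values.

```python
_MISSING = object()  # Sentinel, so a stored None still counts as present.


def _lookup(data: dict, path: str) -> object:
    """Follow a dotted path such as "group.type" through nested dicts."""
    value: object = data
    for key in path.split("."):
        if not isinstance(value, dict) or key not in value:
            return _MISSING
        value = value[key]
    return value


def read_renamed(data: dict, new_name: str, old_name: str) -> object:
    """Hypothetical helper: read the new field, or the old one if it is absent."""
    for path in (new_name, old_name):
        value = _lookup(data, path)
        if value is not _MISSING:
            return value
    raise KeyError(new_name)


# "example" is a placeholder value.
print(read_renamed({"group": {"type": "example"}}, "group.type", "group_type"))  # example
print(read_renamed({"group_type": "example"}, "group.type", "group_type"))  # example
```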

#### `workspace_id` on API keys

Affects you if your code reads `workspace_id` on API keys.

In `2023-06-01`, an API key’s `workspace_id` is the ID of the workspace the key is scoped to. It’s `null` for a key scoped to the default workspace and for a key scoped to the organization.

In `2026-10-21`, `workspace_id` is removed. Read `scope` instead:

* For a key scoped to a workspace, including the default workspace, `scope.workspace_id` is that workspace’s real ID.
* A key scoped to the organization has a `scope` of `{"type": "organization"}`, with no `workspace_id`.

If your code treated a `null` `workspace_id` as the default workspace, compare `scope.workspace_id` with your default workspace’s ID instead. To find that ID, call [List Workspaces](https://platform.claude.com/docs/en/api/organization/workspaces/list) with `include_default=true` and take the workspace named `"Default"`.
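
Because an organization-scoped key has no `scope.workspace_id`, check for it first. This is a minimal sketch with hypothetical helper names and placeholder IDs. It assumes that you already fetched the workspaces, and that each one is a dict with `id` and `name` keys.

```python
def find_default_workspace_id(workspaces: list[dict]) -> str:
    """Hypothetical helper: assumes each workspace has `id` and `name` keys."""
    for workspace in workspaces:
        if workspace["name"] == "Default":
            return workspace["id"]
    raise LookupError("No Default workspace; was include_default=true set?")


def describe_key_scope(api_key: dict, default_workspace_id: str) -> str:
    """Hypothetical helper: tell apart the two cases that used to be null."""
    scope = api_key["scope"]
    if scope.get("type") == "organization":
        return "organization"  # This scope has no workspace_id.
    if scope["workspace_id"] == default_workspace_id:
        return "default workspace"
    return "other workspace"


# Placeholder IDs for illustration.
default_id = find_default_workspace_id([{"id": "ws-1", "name": "Default"}])
print(describe_key_scope({"scope": {"workspace_id": "ws-1"}}, default_id))  # default workspace
```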

## SDK and CLI changes

Earlier SDK and CLI versions sent `anthropic-version: 2023-06-01` with every request. The versions under [Switch to 2026-10-21](https://platform.claude.com/docs/en/api/migration-2026-10-21#upgrade), including their Amazon Bedrock and Google Cloud clients, send `2026-10-21`. The [breaking changes](https://platform.claude.com/docs/en/api/migration-2026-10-21#breaking-changes) apply to them too: the removed parameters and the old field names are also gone from the SDKs’ types and from the CLI’s flags and output.

### `MessageParam` is a union with one type for each role

In earlier versions, `MessageParam` was one type for all roles. Each role now has a type of its own: `UserMessageParam`, `AssistantMessageParam`, and `SystemMessageParam`. `BetaMessageParam` is split the same way, into `BetaUserMessageParam`, `BetaAssistantMessageParam`, and `BetaSystemMessageParam`. The requests that the SDK sends have the same fields and values as before.
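
The following sketch shows why splitting the type by role leaves the request unchanged. The three classes are simplified stand-ins for illustration, not the SDK’s definitions: `content` is a string or a list of blocks, written here as plain dicts.

```python
import json
from typing import Any, Literal, TypedDict, Union


# Simplified stand-ins, not the SDK's types: blocks are written as plain dicts.
class UserMessageParam(TypedDict):
    role: Literal["user"]
    content: Union[str, list[dict[str, Any]]]  # a string or content blocks


class AssistantMessageParam(TypedDict):
    role: Literal["assistant"]
    content: Union[str, list[dict[str, Any]]]  # a string or content blocks


class SystemMessageParam(TypedDict):
    role: Literal["system"]
    content: Union[str, list[dict[str, Any]]]  # a string or text blocks


# `role` tells the members of the union apart.
MessageParam = Union[UserMessageParam, AssistantMessageParam, SystemMessageParam]

message: MessageParam = {"role": "user", "content": "Hello"}
print(json.dumps(message))  # {"role": "user", "content": "Hello"}
```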

<Tabs exclude="shell">
  <Tab title="Python">
    A message written as a dict literal, such as `{"role": "user", "content": "Hello"}`, needs no change.

    In v1, `anthropic.types.MessageParam` was one `TypedDict`. In v2 it is a union of the three types, and `anthropic.types.beta.BetaMessageParam` is a union of its three. Both names still work in annotations, such as `list[MessageParam]`.

    Calling either name now raises a `TypeError`, and a type checker flags it. Write the message as a dict:

    ```python
    from anthropic.types import MessageParam

    # Before
    message = MessageParam(role="user", content="Hello")

    # After
    message: MessageParam = {"role": "user", "content": "Hello"}
    ```

    Subclassing either name also raises a `TypeError`. Subclass the type for the role, such as `UserMessageParam`.

    The remaining changes affect type checking only. A dict whose `role` is a variable that can hold more than one role matches no type in the union, so build the dict for one role at a time:

    ```python
    from typing import Literal

    from anthropic.types import MessageParam


    # Before
    def to_message(role: Literal["user", "assistant"], text: str) -> MessageParam:
        return {"role": role, "content": text}


    # After
    def to_message(role: Literal["user", "assistant"], text: str) -> MessageParam:
        if role == "user":
            return {"role": "user", "content": text}
        return {"role": "assistant", "content": text}
    ```

    Two more changes apply to `BetaMessageParam` only:

    * `clear_at` and `output_config` are keys of `BetaSystemMessageParam`, so a user or assistant message can’t have them.
    * `content` is optional in `BetaSystemMessageParam`, so pyright flags `message["content"]`. Read it with `message.get("content")`, or check first that `message["role"]` is not `"system"`.
  </Tab>

  <Tab title="TypeScript">
    `MessageParam` was one interface. It is now `UserMessageParam | AssistantMessageParam | SystemMessageParam`, and `BetaMessageParam` is likewise a union of its three types. Only the types changed. A message literal that names its role, such as `{ role: "user", content: "Hello, Claude" }`, type-checks as it did, so most code needs no change.

    The system type differs from the other two. Its `content` is a string or text blocks, plus `tool_addition` and `tool_removal` blocks in `beta`, so an image block there no longer compiles. In `beta`, only the system type has `clear_at` and `output_config`, and its `content` is optional.

    Code that handles a message of any role has to check `role` before it replaces or adds content blocks, and before it reads `clear_at` or `output_config`:

    ```typescript
    // Before
    const copy: Anthropic.MessageParam = { ...message, content: blocks };

    // After
    const copy: Anthropic.MessageParam =
      message.role === "system" ? message : { ...message, content: blocks };
    ```

    The `content` of a `BetaMessageParam` can be `undefined`:

    ```typescript
    // Before
    const types =
      typeof message.content === "string" ? [] : message.content.map((block) => block.type);

    // After
    const types = Array.isArray(message.content) ? message.content.map((block) => block.type) : [];
    ```

    The type `BetaMessageParam["content"]` includes `undefined` too. For the content of a user or assistant message, use `BetaMessageContentParam`.

    An interface can’t extend a union, and a class can’t implement one. Use a type alias, or name the type of one role instead.

    ```typescript
    // Before
    interface StoredMessage extends Anthropic.MessageParam {
      id: string;
    }

    // After
    type StoredMessage = Anthropic.MessageParam & { id: string };
    ```
  </Tab>

  <Tab title="C#">
    In v12, `MessageParam` and `BetaMessageParam` were classes whose `Role` and `Content` you set. In v13 each is a union of the three classes for its roles, and the `Role` enums in `Anthropic.Models.Messages` and `Anthropic.Models.Beta.Messages` are gone.

    When you build a message, name the class for its role and delete `Role`. Each class converts to the union implicitly:

    ```csharp
    // Before
    Messages = [new() { Role = Role.User, Content = "Hello, Claude" }],

    // After
    Messages = [new UserMessageParam { Content = "Hello, Claude" }],
    ```

    `new UserMessageParam("Hello, Claude")` works too.

    The classes that hold `Content` change as well:

    * `MessageParamContent` is now `MessageContentParam`, and `BetaMessageParamContent` is now `BetaMessageContentParam`.
    * A system message has a content class of its own. A `SystemMessageParamContent` holds a string or a list of `TextBlockParam`, and a `BetaSystemMessageParamContent` holds a string or a list of `SystemMessageContentBlock`. A `List<ContentBlockParam>` or a `List<BetaContentBlockParam>` no longer converts to it.
    * `ClearAt` and `OutputConfig` are on `BetaSystemMessageParam` only.

    When you read a message, the union still has `Role` and `Content`, but you can’t set them, so a `with` expression goes on the class for the role. `Role` now holds a `MessageParamRole` or a `BetaMessageParamRole`. `BetaMessageParam.Content` can be `null`, because `Content` is optional on `BetaSystemMessageParam`.

    ```csharp
    // Before
    if (message.Role.Value() == Role.Assistant) { }

    // After
    if (message.Role.Value() == MessageParamRole.Assistant) { }
    ```

    `TryPickUser`, `TryPickAssistant`, `TryPickSystem`, `Switch`, and `Match` give you the class for the role.
  </Tab>

  <Tab title="Go">
    In v1, `MessageParam` was one struct with a `Role` and a `Content` field. In v2 it is a union: `OfUser` holds a `*UserMessageParam`, `OfAssistant` an `*AssistantMessageParam`, and `OfSystem` a `*SystemMessageParam`. `BetaMessageParam` changes in the same way. The SDK sends the same JSON as before, apart from the order of the keys in a beta system message.

    `NewUserMessage`, `NewAssistantMessage`, `NewBetaUserMessage`, and the `ToParam` methods of `Message` and `BetaMessage` work as before, so code that builds its messages with them needs no change.

    A struct literal names the type for its role. Leave `Role` out, because each type marshals its own:

    ```go
    // Before
    anthropic.MessageParam{
    	Role:    anthropic.MessageParamRoleAssistant,
    	Content: blocks,
    }

    // After
    anthropic.MessageParam{OfAssistant: &anthropic.AssistantMessageParam{
    	Content: blocks,
    }}
    ```

    Code that reads a message checks which field is set:

    ```go
    // Before
    if message.Role == anthropic.MessageParamRoleUser {
    	blocks = message.Content
    }

    // After
    if message.OfUser != nil {
    	blocks = message.OfUser.Content
    }
    ```

    * The `MessageParamRole` and `BetaMessageParamRole` types and their constants are gone. `message.GetRole()` returns a pointer to the role as a `string`, or `nil` when no field is set.
    * `ClearAt` and `OutputConfig` moved from `BetaMessageParam` to `BetaSystemMessageParam`. The names of the `BetaMessageParamClearAt` type and its constants now start with `BetaSystemMessageParamClearAt`.
    * `SystemMessageParam.Content` is a `[]TextBlockParam`. `BetaSystemMessageParam.Content` is a `[]BetaSystemMessageParamContentUnion`, which holds `text`, `tool_addition`, and `tool_removal` blocks. `NewBetaSystemMessage` takes blocks of that type, so `anthropic.NewBetaTextBlock("Be brief.")` becomes `anthropic.BetaSystemMessageParamContentUnion{OfText: &anthropic.BetaTextBlockParam{Text: "Be brief."}}`.
    * A copy of a `MessageParam` points to the same message as the original. Setting `duplicate.OfUser.Content` changes both, whereas setting `duplicate.Content` in v1 changed only the copy.
    * `mcp.ToMessage` returns an `*mcp.UnsupportedValueError` for a role other than `user` or `assistant`. v1 copied any role into the message.
  </Tab>

  <Tab title="Java">
    In v2, `MessageParam` was a single class with a `role` and a `content`. In v3 it is a union of the three classes, and `MessageParam.Content` is now the top-level `MessageContentParam`. `BetaMessageParam` changes the same way, and its classes have the same names with a `Beta` prefix. The JSON that the SDK sends is the same, except that a beta system message now has `role` before `content`.

    `addUserMessage`, `addAssistantMessage`, and `addSystemMessage` with a `String`, `addMessage` with a `Message` or a `MessageParam`, and `Message.toParam()` don’t change.

    `MessageParam.builder()` and `toBuilder()` are gone. Call the factory method for the role, which is `ofUser`, `ofAssistant`, or `ofSystem`:

    ```java
    // Before
    MessageParam message = MessageParam.builder()
        .role(MessageParam.Role.USER)
        .content("Hello, Claude")
        .build();

    // After
    MessageParam message = MessageParam.ofUser("Hello, Claude");
    ```

    The methods that take a list of content blocks have new names on the builders of `MessageCreateParams`, `StructuredMessageCreateParams`, `MessageCountTokensParams`, and `BatchCreateParams.Request.Params`:

    | v2 | v2 beta | v3 |
    | ----- | ----- | ----- |
    | `addUserMessageOfBlockParams` | `addUserMessageOfBetaContentBlockParams` | `addUserMessageOfContentBlockParams` |
    | `addAssistantMessageOfBlockParams` | `addAssistantMessageOfBetaContentBlockParams` | `addAssistantMessageOfContentBlockParams` |
    | `addSystemMessageOfBlockParams` | `addSystemMessageOfBetaContentBlockParams` | `addSystemMessageOfBlocks` |

    On the content class, `BlockParams` (`BetaContentBlockParams` in beta) becomes `ContentBlockParams` in `ofBlockParams`, `blockParams()`, `isBlockParams()`, `asBlockParams()`, and the visitor’s `visitBlockParams`.

    A system message has its own content class, `SystemMessageParam.Content`, which `addSystemMessage` now takes. Its blocks are `TextBlockParam`, not `ContentBlockParam`. In beta they are `BetaSystemMessageParam.Content.SystemMessageContentBlock`, which has `ofText`, `ofToolAddition`, and `ofToolRemoval`.

    ```java
    // Before
    builder.addSystemMessageOfBlockParams(List.of(ContentBlockParam.ofText(textBlock)));

    // After
    builder.addSystemMessageOfBlocks(List.of(textBlock));
    ```

    When you read a message, `role()` doesn’t change. `content()` returns a `MessageContentParam`, or an `Optional<BetaMessageContentParam>` in beta, where a system message can have no content. `_role()`, `_content()`, and `_additionalProperties()` are now on the class for the role, which `asUser()`, `asAssistant()`, or `asSystem()` returns.
  </Tab>

  <Tab title="PHP">
    The classes are in `Anthropic\Messages`, and the beta classes in `Anthropic\Beta\Messages`. Messages you write as arrays don’t change, and still need their `'role'`.

    `MessageParam::with()` and `BetaMessageParam::with()` remain, and return an instance of the class that goes with `role`. A call with named arguments needs no change. `role` is now the first parameter, so in a positional call swap `content` and `role`, or call `with()` on the role’s class, which takes no `role`. If you pass the arguments in the old order, PHP throws an `UnhandledMatchError`, which PHPStan does not warn about, or a `TypeError` if `content` is a list or `role` is an enum case.

    ```php
    // Before
    MessageParam::with('Hello, Claude', 'user');

    // After
    UserMessageParam::with('Hello, Claude');
    ```

    No object is a `MessageParam` anymore: `instanceof MessageParam` is false, and PHP throws a `TypeError` where a parameter or return type names it. Name the three classes instead:

    ```php
    // Before
    function send(MessageParam $message): void {}

    // After
    function send(UserMessageParam|AssistantMessageParam|SystemMessageParam $message): void {}
    ```

    * `MessageParam::fromArray()` and `(new MessageParam())->withContent()` throw “Call to undefined method”. Call them on the role’s class, which sets `role` itself.
    * `withRole()` now takes only a string: PHP throws a `TypeError` for a `Role` case. To give a message another role, build that role’s class.
    * `clearAt` and `outputConfig` exist only on `BetaSystemMessageParam`, and `BetaMessageParam::with()` drops them for the other two roles. The `BetaMessageParam\ClearAt` enum is now `BetaSystemMessageParam\ClearAt`.
    * `MessageParam\Content` is now `MessageContentParam`, and `BetaMessageParam\Content` is now `BetaMessageContentParam`. Their PHPStan types take the new name too: `ContentShape` is now `MessageContentParamShape`.
    * An array whose `'role'` is a `Role` case still works, but PHPStan now reports it. Write the string.
  </Tab>

  <Tab title="Ruby">
    Messages you write as hashes don’t change.

    In v2, `Anthropic::MessageParam` is a union of `Anthropic::UserMessageParam`, `Anthropic::AssistantMessageParam`, and `Anthropic::SystemMessageParam`. In the same way, `Anthropic::Beta::BetaMessageParam` is a union of its three classes.

    `Anthropic::MessageParam.new(role: :user, content: "Hello, Claude")` still works, and returns an instance of the class for that role. You can also build that class yourself, with no `role:`, as `Anthropic::UserMessageParam.new(content: "Hello, Claude")`. Four things change for code that builds or inspects these instances:

    * `MessageParam.new` takes keywords only, so pass a hash as `MessageParam.new(**hash)`. It raises an `ArgumentError` when `role:` is missing or isn’t one of the three roles.
    * `message.is_a?(Anthropic::MessageParam)` is `false`. A `when Anthropic::MessageParam` branch and `messages.grep(Anthropic::MessageParam)` still match.
    * An instance built with `.new` has no `:role` in its `to_h`, and `message[:role]` is `nil`. `message.role` still returns the role.
    * Only `BetaSystemMessageParam` has `clear_at` and `output_config`. On a user or assistant message, these methods used to return `nil` and now raise a `NoMethodError`.

    ```ruby
    # Before
    typed = messages.select { _1.is_a?(Anthropic::MessageParam) }
    roles = typed.map { _1[:role] }

    # After
    typed = messages.grep(Anthropic::MessageParam)
    roles = typed.map(&:role)
    ```

    The `Role` enum modules stay, but the constants in the following table moved. The names that start with `Beta` are under `Anthropic::Beta`, and the others are under `Anthropic`:

    | Removed | Use instead |
    | ----- | ----- |
    | `MessageParam::Content` | `MessageContentParam`, or `SystemMessageParam::Content` for a system message |
    | `BetaMessageParam::Content` | `BetaMessageContentParam`, or `BetaSystemMessageParam::Content` for a system message |
    | `BetaMessageParam::ClearAt` | `BetaSystemMessageParam::ClearAt` |

    If you type-check with Sorbet, `MessageParam::OrHash` is gone, and `Anthropic::MessageParam` as a type no longer accepts an instance. Use `Anthropic::MessageParam::Variants` for the three classes, each of which has its own `OrHash`. In RBS, a value typed `Anthropic::MessageParam` has no `role` or `content`. Use the `Anthropic::Models::message_param` alias, which was the hash form of a message and is now the union of the three classes. The beta names are `BetaMessageParam::Variants` and `Anthropic::Models::Beta::beta_message_param`.
  </Tab>
</Tabs>
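
Two beta changes recur across the tabs: a system message can have no `content`, and only a system message has `clear_at` and `output_config`. This minimal sketch handles both for messages stored as plain dicts. The helper names are hypothetical.

```python
SYSTEM_ONLY_KEYS = ("clear_at", "output_config")


def block_types(message: dict) -> list[str]:
    """Hypothetical helper: list the block types, or nothing if there are no blocks."""
    content = message.get("content")  # Can be absent on a beta system message.
    if not isinstance(content, list):
        return []  # Covers both string content and missing content.
    return [block["type"] for block in content]


def drop_system_only_keys(message: dict) -> dict:
    """Hypothetical helper: return a copy without keys that the role can't have."""
    if message["role"] == "system":
        return dict(message)
    return {key: value for key, value in message.items() if key not in SYSTEM_ONLY_KEYS}


print(block_types({"role": "system"}))  # []
```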

### One-value enums are constants

This affects the C#, Go, Java, PHP, and Ruby SDKs and one CLI flag. In earlier versions, a required field that can hold only one value had an enum type of its own with a single member. These fields are now constants, and the enum types are gone. The JSON that the SDK sends and reads is the same.

<Tabs exclude="shell:cURL, python, typescript">
  <Tab title="CLI">
    `--type` is optional on `ant beta:sessions:resources add`. `file` is the only value `--type` can take there, so v2 sends it for you. Commands that still pass `--type file` keep working, so there is nothing to change.
  </Tab>

  <Tab title="C#">
    In v12, such a `required` property had an enum with a single member, such as `BetaManagedAgentsTextBlockType.Text`. Nearly all of them are the `Type` property of a class under `Anthropic.Models.Beta`: `Agents`, `DeploymentRuns`, `Deployments`, `Dreams`, `Environments`, `MemoryStores`, `Sessions`, `UserProfiles`, and `Vaults`. In v13 these properties are a `JsonElement` that the constructor fills in, as `TextBlockParam.Type` already was.

    An optional property, such as `BetaManagedAgentsGlobToolConfigParams.Type`, keeps its enum. Two of those enums have a new name:

    | v12 | v13 |
    | ----- | ----- |
    | `BetaManagedAgentsBashToolConfigParamsType` | `Anthropic.Models.Beta.Agents.Type` |
    | `BetaPackagesType` | `Anthropic.Models.Beta.Environments.Type` |

    When you build an object, delete the property:

    ```csharp
    // Before
    new BetaManagedAgentsTextBlock
    {
        Type = BetaManagedAgentsTextBlockType.Text,
        Text = "Hello Claude!",
    };

    // After
    new BetaManagedAgentsTextBlock { Text = "Hello Claude!" };
    ```

    A class that is left with one required property also gains a constructor that takes it, so `new BetaManagedAgentsTextBlock("Hello Claude!")` works too. A class that is left with none is built with `new BetaManagedAgentsAlwaysAllowPolicy()`.

    When you read one, compare the string:

    ```csharp
    // Before
    if (message.Type.Value() == BetaManagedAgentsAgentMessageEventType.AgentMessage) { }

    // After
    if (message.Type.GetString() == "agent.message") { }
    ```

    To tell the variants of a union apart, keep using its `TryPick*`, `Switch`, and `Match` methods, which don’t change.
  </Tab>

  <Tab title="Go">
    An example of such an enum type and its constant is `BetaManagedAgentsTextBlockType` and `BetaManagedAgentsTextBlockTypeText`. Nearly all of them are the `Type` field of a struct under `client.Beta`: Agents, Deployments, Deployment Runs, Dreams, Environments, Memory Stores, Sessions, User Profiles, and Vaults. In v2 these fields use a type from the `shared/constant` package, as `TextBlockParam.Type` already did. An optional field, such as `BetaManagedAgentsBashToolConfigParams.Type`, keeps its enum.

    In a request, delete the field. It marshals as its one value when you leave it out:

    ```go
    // Before
    anthropic.BetaManagedAgentsTextBlockParam{
    	Type: anthropic.BetaManagedAgentsTextBlockTypeText,
    	Text: "Hello Claude!",
    }

    // After
    anthropic.BetaManagedAgentsTextBlockParam{
    	Text: "Hello Claude!",
    }
    ```

    A struct whose only field was that `Type` now has a constructor, such as `NewBetaManagedAgentsAlwaysAllowPolicyParam()`. As a union member, a pointer to the empty struct works too: `OfAlwaysAllow: &anthropic.BetaManagedAgentsAlwaysAllowPolicyParam{}`.

    In a response, compare with the string:

    ```go
    // Before
    switch event.Type {
    case string(anthropic.BetaManagedAgentsAgentMessageEventTypeAgentMessage):
    }

    // After
    switch event.Type {
    case "agent.message":
    }
    ```

    A variable, field, or parameter of yours that was declared with one of the removed types takes the new type of the field, such as `constant.AgentMessage`. `constant.ValueOf[constant.AgentMessage]()` returns its value.

    The union constructors change with the fields. These five lose their `type_` argument:

    * `BetaManagedAgentsEventParamsOfUserToolConfirmation`
    * `BetaManagedAgentsEventParamsOfUserDefineOutcome`
    * `BetaManagedAgentsDeploymentInitialEventParamsOfUserDefineOutcome`
    * `BetaManagedAgentsMultiagentRosterEntryParamsOfBetaManagedAgentsAgents` (`BetaManagedAgentsMultiagentRosterEntryParamsOfBetaManagedAgentsAgent` in the latest version)
    * `BetaManagedAgentsMultiagentRosterEntryParamsOfBetaManagedAgentsAdvisors` (`BetaManagedAgentsMultiagentRosterEntryParamsOfBetaManagedAgentsAdvisor` in the latest version)

    These four took no other argument, so they are gone. Set the union’s field to a pointer to the empty struct, such as `BetaManagedAgentsEventParamsUnion{OfUserInterrupt: &anthropic.BetaManagedAgentsUserInterruptEventParams{}}`:

    * `BetaManagedAgentsEventParamsOfUserInterrupt`
    * `BetaManagedAgentsMultiagentRosterEntryParamsOfBetaManagedAgentsMultiagentSelfs`
    * `BetaManagedAgentsCredentialNetworkingParamsOfUnrestricted`
    * `BetaOutputBehaviorParamOfCreateNew`

    The [latest version of the Go SDK](https://platform.claude.com/docs/en/cli-sdks-libraries/sdks/go#installation) drops a stray `s` from the six beta union field names below, and from the constructors named after the first two. The other four have no constructor in v2. Older v2 versions keep the `s`, so if Go reports one of these names as `undefined` or as an `unknown field`, try the other spelling.

    * `OfBetaManagedAgentsAgents` becomes `OfBetaManagedAgentsAgent`.
    * `OfBetaManagedAgentsAdvisors` becomes `OfBetaManagedAgentsAdvisor`.
    * `OfBetaManagedAgentsMultiagentSelfs` becomes `OfBetaManagedAgentsMultiagentSelf`.
    * `OfBetaManagedAgentsAgentWithOverridess` becomes `OfBetaManagedAgentsAgentWithOverrides`.
    * `OfBetaManagedAgentsModelConfigsEffortBetaManagedAgentsEffortLevel` becomes `OfBetaManagedAgentsModelConfigEffortBetaManagedAgentsEffortLevel`.
    * `OfContainers` becomes `OfContainer` in the beta unions. `MessageCreateParamsContainerUnion` keeps `OfContainers`.
  </Tab>

  <Tab title="Java">
    An example of such an enum is the nested class `BetaManagedAgentsTextBlock.Type`, with its one member `TEXT`. Nearly all of them are the `type` of a class in one of these packages under `com.anthropic.models.beta`: `agents`, `deploymentruns`, `deployments`, `dreams`, `environments`, `memorystores`, `sessions`, `userprofiles`, and `vaults`. In v3 these fields are a `JsonValue` that the builder fills in, as the `type` of `TextBlockParam` already was. An optional field, such as the `type` of `BetaManagedAgentsBashToolConfigParams`, keeps its enum.

    When you build an object, delete the call:

    ```java
    // Before
    BetaManagedAgentsTextBlock block = BetaManagedAgentsTextBlock.builder()
        .type(BetaManagedAgentsTextBlock.Type.TEXT)
        .text("Hello Claude!")
        .build();

    // After
    BetaManagedAgentsTextBlock block = BetaManagedAgentsTextBlock.builder()
        .text("Hello Claude!")
        .build();
    ```

    A class that is left with one required field also gains a factory method that takes it, so `BetaManagedAgentsTextBlock.of("Hello Claude!")` works too. A class that is left with none loses `of(type)`, and its unions lose the overload that took the enum, such as `ofAlwaysAllow(type)`. Build such a class with its builder, as in `BetaManagedAgentsAlwaysAllowPolicy.builder().build()`.

    When you read an object, `type()` is gone and `_type()` returns the `com.anthropic.core.JsonValue`:

    ```java
    // Before
    if (message.type().equals(BetaManagedAgentsAgentMessageEvent.Type.AGENT_MESSAGE)) {}

    // After
    if (message._type().equals(JsonValue.from("agent.message"))) {}
    ```

    To tell the variants of a union apart, keep using its `is*()` and `as*()` methods and its visitor, which don’t change.
  </Tab>

  <Tab title="PHP">
    An example of such an enum case is `Anthropic\Beta\Sessions\Events\ManagedAgentsTextBlock\Type::TEXT`. Nearly all of them are the `type` of a Managed Agents class under `Anthropic\Beta`. These properties are now a string with that one value as their default, as the `type` of `Anthropic\Messages\TextBlockParam` already was. An optional property, such as the `type` of `Anthropic\Beta\Environments\BetaPackages`, keeps its enum.

    `with()` no longer takes `type`. Remove it: PHP throws “Unknown named parameter” for a leftover `type:`, and in a positional call the arguments after it move up by one.

    ```php
    // Before
    ManagedAgentsTextBlock::with(text: 'Hello Claude!', type: Type::TEXT);

    // After
    ManagedAgentsTextBlock::with(text: 'Hello Claude!');
    ```

    Where you compared with an enum case, compare with the string:

    ```php
    // Before
    $event->type === Type::AGENT_MESSAGE->value;

    // After
    $event->type === 'agent.message';
    ```

    * `withType()` and the `type` argument of `$client->beta->sessions->resources->add()` take only the string now. In `add()` it defaults to `'file'`, so you can leave it out.
    * Requests you write as arrays don’t change, and still need their `'type'`.
  </Tab>

  <Tab title="Ruby">
    An example of such an enum constant is `Anthropic::Beta::Sessions::BetaManagedAgentsTextBlock::Type::TEXT`. Nearly all of them are the `type` of a Managed Agents class under `Anthropic::Beta`. In v2 these fields are declared as a constant, as the `type` of `Anthropic::TextBlockParam` already was. An optional field, such as the `type` of `Anthropic::Beta::BetaManagedAgentsGlobToolConfigParams`, keeps its enum.

    Replace a removed constant with its symbol:

    ```ruby
    # Before
    event.type == Anthropic::Beta::Sessions::BetaManagedAgentsAgentMessageEvent::Type::AGENT_MESSAGE

    # After
    event.type == :"agent.message"
    ```

    Requests you write as hashes don’t change, and still need their `type`:

    ```ruby
    client.beta.sessions.events.send_(
      session.id,
      events: [{type: "user.message", content: [{type: "text", text: "Hello Claude!"}]}]
    )
    ```

    When you build a model instance, `type:` now has a default, so you can leave it out: `Anthropic::Beta::Sessions::BetaManagedAgentsTextBlock.new(text: "Hello Claude!")`. The same goes for the `type:` keyword of `client.beta.sessions.resources.add`.

    If you type-check with Sorbet, the `Type::OrSymbol` and `Type::TaggedSymbol` aliases of these modules are gone with them, and the fields are a `Symbol`. `OrSymbol` also allowed a `String`, so `.new(type: "text")` no longer type-checks. Drop the keyword or pass `:text`. In RBS, the `type_` alias of each class is gone, and the field is the literal, such as `:text`.
  </Tab>
</Tabs>

### Client-side compaction is removed from the tool runner

This affects the TypeScript and Ruby SDKs. Client-side compaction in the tool runner is removed in favor of server-side compaction, which summarizes the conversation inside the API instead of with an extra request from the client.

<Tabs exclude="shell, python, csharp, go, java, php">
  <Tab title="TypeScript">
    The `compactionControl` option and the `@anthropic-ai/sdk/lib/tools/CompactionControl` module are gone. The option stopped working in v0.129.0, where passing it threw an `AnthropicError`. It isn’t in the tool runner’s parameters type, so TypeScript reports it as an unknown property.

    To keep compacting automatically at a token threshold:

    ```typescript
    // Before
    const runner = client.beta.messages.toolRunner({
      // ...
      compactionControl: { enabled: true, contextTokenThreshold: 100_000 }
    });

    // After
    const runner = client.beta.messages.toolRunner({
      // ...
      betas: ["compact-2026-01-12"],
      context_management: {
        edits: [{ type: "compact_20260112", trigger: { type: "input_tokens", value: 100_000 } }]
      }
    });
    ```

    To decide yourself when the conversation is compacted, call [`runner.compactBeforeNextTurn()`](https://github.com/anthropics/anthropic-sdk-typescript/blob/main/helpers.md#compaction).
  </Tab>

  <Tab title="Ruby">
    The `compaction_control:` option is gone. It stopped working in v1.74.0, where passing it raised an `ArgumentError`.

    To keep compacting automatically at a token threshold:

    ```ruby
    # Before
    runner = client.beta.messages.tool_runner(
      # ...
      compaction_control: {enabled: true, context_token_threshold: 100_000}
    )

    # After
    runner = client.beta.messages.tool_runner(
      # ...
      betas: ["compact-2026-01-12"],
      context_management: {
        edits: [{type: :compact_20260112, trigger: {type: :input_tokens, value: 100_000}}]
      }
    )
    ```

    To decide yourself when the conversation is compacted, call [`#compact_before_next_turn`](https://github.com/anthropics/anthropic-sdk-ruby/blob/main/helpers.md#compact_before_next_turn---compact-the-conversation) on the runner.
  </Tab>
</Tabs>

The trigger threshold must be at least 50,000 tokens. See [compaction](https://platform.claude.com/docs/en/build-with-claude/compaction-threshold) for the other options (`pause_after_compaction`, custom `instructions`).
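
If an old client-side threshold came from your own configuration, it may be below that minimum. The following is a minimal sketch of catching this before the request is sent. `compactionParams` is a hypothetical helper, not part of the SDK; the parameters it returns are the ones from the examples in this section.

```typescript
// Smallest trigger threshold that server-side compaction accepts.
const MIN_TRIGGER_TOKENS = 50_000;

// Hypothetical helper: builds the server-side compaction parameters
// for a given input token threshold.
function compactionParams(thresholdTokens: number) {
  if (thresholdTokens < MIN_TRIGGER_TOKENS) {
    throw new RangeError(`The threshold must be at least ${MIN_TRIGGER_TOKENS} tokens`);
  }
  return {
    betas: ["compact-2026-01-12"],
    context_management: {
      edits: [
        {
          type: "compact_20260112" as const,
          trigger: { type: "input_tokens" as const, value: thresholdTokens }
        }
      ]
    }
  };
}
```

Spreading `...compactionParams(100_000)` into the tool runner’s parameters overwrites any `betas` or `context_management` listed before it, so merge them by hand if you already set either one.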

### Text Completions is removed

The legacy Text Completions API is removed from the TypeScript, Go, Java, and Ruby SDKs and from the CLI. Newer models and features don’t support it. Use the [Messages API](https://platform.claude.com/docs/en/build-with-claude/working-with-messages) instead.
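
The main change is from a single prompt string to a list of messages. The following is a minimal sketch, assuming that your prompts use the legacy `\n\nHuman:` and `\n\nAssistant:` turn markers and that any text before the first marker is a system prompt. `promptToMessages` is a hypothetical helper, not part of the SDK.

```typescript
type Turn = { role: "user" | "assistant"; content: string };

// Hypothetical helper. Assumes "\n\nHuman:" and "\n\nAssistant:" mark the turns.
function promptToMessages(prompt: string): { system?: string; messages: Turn[] } {
  // The capture group keeps each speaker: [before, speaker, text, speaker, text, ...].
  const [before, ...parts] = prompt.split(/\n\n(Human|Assistant):/);
  const messages: Turn[] = [];
  for (let i = 0; i < parts.length; i += 2) {
    const content = parts[i + 1].trim();
    // Skip empty turns, such as the trailing "Assistant:" marker.
    if (content === "") continue;
    messages.push({ role: parts[i] === "Human" ? "user" : "assistant", content });
  }
  // Assumption: text before the first marker is the system prompt.
  const system = before.trim();
  return system ? { system, messages } : { messages };
}

const requestBody = {
  model: "claude-opus-5-6",
  max_tokens: 1024,
  ...promptToMessages("\n\nHuman: Hello, Claude\n\nAssistant:")
};
// requestBody.messages is [{ role: "user", content: "Hello, Claude" }]
```

A converter like this can help with stored prompts, but code that builds `messages` directly avoids ambiguity when user text itself contains a turn marker.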

### `betas` is removed from the non-beta Models methods

The non-beta Models methods no longer take `betas` (C# and Go: `Betas`; Java: `.addBeta()`), and the `ant models` commands no longer take `--beta`. To send beta headers, call the same methods on `client.beta.models` (C# and Go: `client.Beta.Models`; Java: `client.beta().models()`; PHP: `$client->beta->models`), or use `ant beta:models` in the CLI. In the SDK, those methods return `BetaModelInfo` (Ruby: `Anthropic::Beta::BetaModelInfo`) where the non-beta ones return `ModelInfo` (Ruby: `Anthropic::ModelInfo`).

<Tabs exclude="shell:cURL">
  <Tab title="CLI">
    ```bash
    # Before
    ant models list --beta "$BETA"

    # After
    ant beta:models list --beta "$BETA"
    ```
  </Tab>

  <Tab title="Python">
    `client.models.retrieve()` and `client.models.list()` no longer take `betas` (passing it is a `TypeError`, and a type checker flags it), and `anthropic.types.ModelListParams` no longer has a `betas` key.

    ```python
    # Before
    page = client.models.list(betas=[beta])

    # After
    page = client.beta.models.list(betas=[beta])
    ```
  </Tab>

  <Tab title="TypeScript">
    `Anthropic.ModelRetrieveParams` and `Anthropic.ModelListParams` no longer have a `betas` property.

    ```typescript
    // Before
    const page = await client.models.list({ betas: [beta] });

    // After
    const page = await client.beta.models.list({ betas: [beta] });
    ```
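
    If your code passes betas only some of the time, it now has to pick between the two methods. The following is a minimal sketch. `listModels` and `ModelsClient` are hypothetical names; `ModelsClient` describes only the two calls the helper makes, and treating betas as plain strings is an assumption.

    ```typescript
    // Hypothetical type: only the part of the client that the helper calls.
    interface ModelsClient<Page, BetaPage> {
      models: { list(): Page };
      beta: { models: { list(params: { betas: string[] }): BetaPage } };
    }

    // Hypothetical helper: uses the beta method only when there are betas to send.
    function listModels<Page, BetaPage>(
      client: ModelsClient<Page, BetaPage>,
      betas: string[] = []
    ): Page | BetaPage {
      return betas.length > 0 ? client.beta.models.list({ betas }) : client.models.list();
    }
    ```

    The return type is a union because the two methods return different model types, so callers have to handle both.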
  </Tab>

  <Tab title="C#">
    `ModelRetrieveParams` and `ModelListParams` in `Anthropic.Models.Models` no longer have a `Betas` property. The methods on `client.Beta.Models` take the classes of the same names in `Anthropic.Models.Beta.Models`.

    ```csharp
    // Before
    using Anthropic.Models.Models;

    var page = await client.Models.List(new ModelListParams { Betas = [beta] });

    // After
    using Anthropic.Models.Beta.Models;

    var page = await client.Beta.Models.List(new ModelListParams { Betas = [beta] });
    ```
  </Tab>

  <Tab title="Go">
    `ModelGetParams` and `ModelListParams` no longer have a `Betas` field.

    ```go
    // Before
    page, err := client.Models.List(ctx, anthropic.ModelListParams{
    	Betas: []anthropic.AnthropicBeta{beta},
    })

    // After
    page, err := client.Beta.Models.List(ctx, anthropic.BetaModelListParams{
    	Betas: []anthropic.AnthropicBeta{beta},
    })
    ```
  </Tab>

  <Tab title="Java">
    `ModelRetrieveParams` and `ModelListParams` in `com.anthropic.models.models` no longer have `betas()`, and their builders no longer have `betas` and `addBeta`. The methods on `client.beta().models()` take the classes of the same names in `com.anthropic.models.beta.models`.

    ```java
    // Before
    import com.anthropic.models.models.ModelListPage;
    import com.anthropic.models.models.ModelListParams;

    ModelListPage page = client.models().list(ModelListParams.builder()
        .addBeta(beta)
        .build());

    // After
    import com.anthropic.models.beta.models.ModelListPage;
    import com.anthropic.models.beta.models.ModelListParams;

    ModelListPage page = client.beta().models().list(ModelListParams.builder()
        .addBeta(beta)
        .build());
    ```
  </Tab>

  <Tab title="PHP">
    `$client->models->retrieve()` and `$client->models->list()` no longer take `betas` (passing it throws `Error: Unknown named parameter $betas`), and `Anthropic\Models\ModelRetrieveParams` and `Anthropic\Models\ModelListParams` no longer have a `betas` property.

    ```php
    // Before
    $page = $client->models->list(betas: [$beta]);

    // After
    $page = $client->beta->models->list(betas: [$beta]);
    ```

    If you pass arguments by position, `workspaceID` and `requestOptions` each move up one place in both methods.
  </Tab>

  <Tab title="Ruby">
    `client.models.retrieve` and `client.models.list` no longer take `betas:`, and `Anthropic::ModelRetrieveParams` and `Anthropic::ModelListParams` no longer have a `betas` field.

    ```ruby
    # Before
    page = client.models.list(betas: [beta])

    # After
    page = client.beta.models.list(betas: [beta])
    ```

    Passing `betas:` to `client.models` does not raise, but it no longer sets the `anthropic-beta` header.
  </Tab>
</Tabs>

### API keys are sent as `Authorization: Bearer`

The SDK and the CLI send your API key as `Authorization: Bearer <key>` instead of in the `X-Api-Key` header. Change any proxy or gateway that reads or sets `X-Api-Key` to use `Authorization`, or [send the key in `X-Api-Key` yourself](https://platform.claude.com/docs/en/api/migration-2026-10-21#sdk-proxy-x-api-key). Also change code in your own program that reads `X-Api-Key`, such as middleware, a log filter, or a test stub. The Claude API accepts a key in either header.

```text wrap
# Before
X-Api-Key: <key>

# After
Authorization: Bearer <key>
```
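
While old and new clients run side by side, such code has to handle both headers. The following is a minimal sketch, assuming that headers arrive as a plain object with lowercase names. `readCredential` and `redactCredentials` are hypothetical helpers, not part of the SDK.

```typescript
// Assumption: header names are already lowercase.
type HeaderMap = Record<string, string | undefined>;

// Hypothetical helper: returns the bearer value, or X-Api-Key if there is none.
function readCredential(headers: HeaderMap): string | undefined {
  const match = /^Bearer (.+)$/i.exec(headers["authorization"] ?? "");
  return match ? match[1] : headers["x-api-key"];
}

// Hypothetical log filter: returns a copy with both credential headers masked.
function redactCredentials(headers: HeaderMap): HeaderMap {
  const copy = { ...headers };
  for (const headerName of ["authorization", "x-api-key"]) {
    if (copy[headerName] !== undefined) copy[headerName] = "<REDACTED>";
  }
  return copy;
}
```

A log filter that masks only `X-Api-Key` would now write the key to the log. The bearer value can also be an authentication token, so the header name alone no longer tells you which kind of credential a request carries.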

<Tabs>
  <Tab title="CLI">
    This applies to a key in `ANTHROPIC_API_KEY` and to one piped to `--api-key-stdin`.

    With `--debug`, the request log now shows `Authorization: Bearer <REDACTED>` where it showed `X-Api-Key: <REDACTED>`.
  </Tab>

  <Tab title="Python">
    `Authorization` is the header `auth_token` already uses.

    This applies to the `api_key` argument and the `ANTHROPIC_API_KEY` environment variable of `Anthropic` and `AsyncAnthropic`, and to `api_key` and `ANTHROPIC_AWS_API_KEY` of `AnthropicAWS`. `AnthropicFoundry` still sends its key as `x-api-key`, and `AnthropicBedrockMantle` already sent a bearer token.
  </Tab>

  <Tab title="TypeScript">
    `Authorization` is the header the `authToken` option already uses.

    This applies to the `apiKey` option, the `ANTHROPIC_API_KEY` environment variable, and `apiKey` and `ANTHROPIC_AWS_API_KEY` in `@anthropic-ai/aws-sdk`. `apiKey` in `@anthropic-ai/foundry-sdk` still goes out as `X-Api-Key`, and `apiKey` in `@anthropic-ai/bedrock-sdk` was already a bearer token.
  </Tab>

  <Tab title="C#">
    `Authorization` is the header `AuthToken` already uses.

    This applies to `ApiKey` on `AnthropicClient` and `ClientOptions` and to the `ANTHROPIC_API_KEY` environment variable. In the `Anthropic.Aws` release that depends on v13, it also applies to `ApiKey` in `AwsClientOptions` and to `ANTHROPIC_AWS_API_KEY`. `AnthropicFoundryApiKeyCredentials` still sends its key as `x-api-key`, and `ApiKey` in `MantleAwsClientOptions` was already a bearer token.
  </Tab>

  <Tab title="Go">
    This applies to `option.WithAPIKey`, the `ANTHROPIC_API_KEY` environment variable, and `APIKey` in `aws.ClientConfig` (or `ANTHROPIC_AWS_API_KEY`). `APIKey` in `foundry.ClientConfig` (or `ANTHROPIC_FOUNDRY_API_KEY`) still goes out as `X-Api-Key`, and `APIKey` in `bedrock.MantleClientConfig` was already a bearer token.
  </Tab>

  <Tab title="Java">
    `Authorization` is the header `authToken` already uses.

    This applies to `apiKey` on the `AnthropicOkHttpClient`, `AnthropicOkHttpClientAsync`, and `AnthropicBackend` builders, the `ANTHROPIC_API_KEY` environment variable, and the `anthropic.apiKey` system property. `apiKey` on the `FoundryBackend` builder still goes out as `x-api-key`. `apiKey` on the `AwsBackend`, `BedrockBackend`, and `BedrockMantleBackend` builders was already a bearer token.
  </Tab>

  <Tab title="PHP">
    `Authorization` is the header `authToken` already uses.

    This applies to the `apiKey` argument and the `ANTHROPIC_API_KEY` environment variable of `Anthropic\Client`, and to `apiKey` and `ANTHROPIC_AWS_API_KEY` of `Anthropic\Aws\Client`. `Anthropic\Foundry\Client` still sends its key as `x-api-key`, and `Anthropic\Bedrock\MantleClient` already sent a bearer token.
  </Tab>

  <Tab title="Ruby">
    `Authorization` is the header `auth_token:` already uses.

    This applies to the `api_key:` argument and the `ANTHROPIC_API_KEY` environment variable of `Anthropic::Client`, and to `api_key:` and `ANTHROPIC_AWS_API_KEY` of `Anthropic::AWSClient`. `Anthropic::FoundryClient` sends its key as `x-api-key`, and `Anthropic::BedrockMantleClient` already sent a bearer token.

    The SDK drops `Authorization` when it follows a redirect to another origin, which includes a redirect from `http` to `https` on the same host. The key is now dropped there too.
  </Tab>
</Tabs>

#### If a proxy or gateway reads `X-Api-Key`

<Tabs exclude="shell:cURL">
  <Tab title="CLI">
    If `--base-url` or `ANTHROPIC_BASE_URL` points `ant` at a proxy or gateway that reads `X-Api-Key`, change it to read the key from `Authorization`. If you can’t change it, see [Custom headers](https://platform.claude.com/docs/en/cli-sdks-libraries/cli/using#custom-headers).
  </Tab>

  <Tab title="Python">
    Move the key back with an `auth` function on the HTTP client. It runs on every request the client sends, including retries:

    ```python
    import os

    import httpx2
    from anthropic import Anthropic, DefaultHttpxClient

    api_key = os.environ["ANTHROPIC_API_KEY"]


    def send_x_api_key(request: httpx2.Request) -> httpx2.Request:
        # Rewrite only requests that carry this key as a bearer token.
        if request.headers.get("Authorization") == f"Bearer {api_key}":
            del request.headers["Authorization"]
            request.headers["X-Api-Key"] = api_key
        return request


    client = Anthropic(api_key=api_key, http_client=DefaultHttpxClient(auth=send_x_api_key))
    ```

    `AsyncAnthropic` takes the same function, in `http_client=DefaultAsyncHttpxClient(auth=send_x_api_key)`.
  </Tab>

  <Tab title="TypeScript">
    Set the header yourself. `Authorization: null` stops the key from going out there as well:

    ```typescript
    import Anthropic from "@anthropic-ai/sdk";

    const client = new Anthropic({
      apiKey,
      defaultHeaders: { "X-Api-Key": apiKey, Authorization: null }
    });
    ```

    If the proxy adds the credential and your client has none, v0 let you say so with either `"X-Api-Key": null` or `Authorization: null` in `defaultHeaders`. v1 accepts only `Authorization: null`.
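
    For that setup, the options might look like this sketch. The proxy URL is a hypothetical placeholder, and pointing the client at the proxy with `baseURL` is an assumption about your deployment.

    ```typescript
    // Options for a client whose proxy adds the credential.
    const proxyClientOptions = {
      baseURL: "https://proxy.example.com", // hypothetical proxy address
      // v0 also accepted { "X-Api-Key": null } here; v1 accepts only this form.
      defaultHeaders: { Authorization: null }
    };
    ```

    Pass the object to `new Anthropic(proxyClientOptions)`.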

    The environment work poller and worker are given their own key, so they leave `X-Api-Key` and `Authorization` default headers out of their own requests.
  </Tab>

  <Tab title="C#">
    Set the header yourself with `ExtraHeaders`. Setting `ApiKey` and `AuthToken` to `null` stops a credential found in `ANTHROPIC_API_KEY` or `ANTHROPIC_AUTH_TOKEN` from going out as well:

    ```csharp
    AnthropicClient client = new(
        new ClientOptions
        {
            ApiKey = null,
            AuthToken = null,
            ExtraHeaders = new Dictionary<string, string> { ["X-Api-Key"] = apiKey },
        }
    );
    ```
  </Tab>

  <Tab title="Go">
    Set the header yourself. `option.WithHeaderDel` stops a key found in `ANTHROPIC_API_KEY` from going out as well:

    ```go
    client := anthropic.NewClient(
    	option.WithHeader("X-Api-Key", apiKey),
    	option.WithHeaderDel("Authorization"),
    )
    ```

    `environments.WorkPoller` and `environments.EnvironmentWorker` are given their own key, so they leave a hand-set `X-Api-Key` out of their own requests.
  </Tab>

  <Tab title="Java">
    Set the header yourself instead of calling `apiKey`:

    ```java
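    import com.anthropic.client.AnthropicClient;
    import com.anthropic.client.okhttp.AnthropicOkHttpClient;

    AnthropicClient client = AnthropicOkHttpClient.builder()
        .putHeader("X-Api-Key", apiKey)
        .build();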
    ```
  </Tab>

  <Tab title="PHP">
    Move the key back with a middleware:

    ```php
    use Anthropic\Client;
    use Psr\Http\Message\RequestInterface;
    use Psr\Http\Message\ResponseInterface;

    $sendXApiKey = fn (RequestInterface $request, callable $next): ResponseInterface => $next(
        $request->withoutHeader('Authorization')->withHeader('X-Api-Key', $apiKey)
    );

    $client = new Client(apiKey: $apiKey, requestOptions: ['middleware' => [$sendXApiKey]]);
    ```

    Do not use the client’s `extraHeaders` for this. A request that has `extraHeaders` of its own replaces the client’s, and every endpoint under `$client->beta` that needs a beta header has them.
  </Tab>

  <Tab title="Ruby">
    Move the key back with a middleware:

    ```ruby
    send_x_api_key = lambda do |req, nxt|
      next nxt.call(req) unless req.headers["authorization"] == "Bearer #{api_key}"
      nxt.call(req.with(headers: {**req.headers.except("authorization"), "x-api-key" => api_key}))
    end

    client = Anthropic::Client.new(api_key: api_key, middleware: send_x_api_key)
    ```

    The first line of the lambda’s body passes a request through unchanged when it doesn’t carry the key, such as one that was redirected to another origin.

    `Anthropic::AWSClient` takes no `middleware:` argument. Pass the middleware with each request instead, as `request_options: {middleware: send_x_api_key}`.
  </Tab>
</Tabs>

#### If you set or removed `X-Api-Key` on a request

This affects the Python, TypeScript, Go, PHP, and Ruby SDKs.

If you removed `X-Api-Key` so that a request sent only an authentication token, delete that code instead of changing it, because removing `Authorization` would remove the token. [A client holds one credential](https://platform.claude.com/docs/en/api/migration-2026-10-21#sdk-one-credential), so make sure that it’s the token: with none passed in code and both `ANTHROPIC_API_KEY` and `ANTHROPIC_AUTH_TOKEN` set, the client uses the key.

<Tabs exclude="shell, csharp, java">
  <Tab title="Python">
    Code that passes `extra_headers={"X-Api-Key": omit}` to keep the key off a request no longer does that. Pass `extra_headers={"Authorization": omit}` instead.

    `extra_headers={"X-Api-Key": other_key}` no longer replaces the client’s key: both keys go out. To send another key with one request, pass `extra_headers={"Authorization": f"Bearer {other_key}"}`.
  </Tab>

  <Tab title="TypeScript">
    `headers: { "X-Api-Key": otherKey }` in a request’s options no longer replaces the client’s key: both keys go out. To send another key with one request, pass ``headers: { Authorization: `Bearer ${otherKey}` }``.
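
    A small model shows why both keys go out. This is a sketch, not the SDK’s code: `outgoingHeaders` is a hypothetical function, and it assumes that a request header replaces the client header of the same name (ignoring case) and that `null` removes it.

    ```typescript
    type HeaderOverrides = Record<string, string | null>;

    // Hypothetical model of how request headers combine with the client's key.
    function outgoingHeaders(clientKey: string, overrides: HeaderOverrides): Record<string, string> {
      const headers: Record<string, string> = { authorization: `Bearer ${clientKey}` };
      for (const headerName of Object.keys(overrides)) {
        const value = overrides[headerName];
        // Assumption: names match case-insensitively, and null removes a header.
        if (value === null) delete headers[headerName.toLowerCase()];
        else headers[headerName.toLowerCase()] = value;
      }
      return headers;
    }

    // A different header name, so nothing is replaced:
    // { authorization: "Bearer key-a", "x-api-key": "key-b" }
    const bothKeys = outgoingHeaders("key-a", { "X-Api-Key": "key-b" });

    // The same header name, so the client's key is replaced:
    // { authorization: "Bearer key-b" }
    const oneKey = outgoingHeaders("key-a", { Authorization: "Bearer key-b" });
    ```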
  </Tab>

  <Tab title="Go">
    `option.WithHeaderDel("X-Api-Key")` no longer keeps the key off a request. Delete `Authorization` instead:

    ```go
    // Before
    client.Messages.New(ctx, params, option.WithHeaderDel("X-Api-Key"))

    // After
    client.Messages.New(ctx, params, option.WithHeaderDel("Authorization"))
    ```

    `option.WithHeader("X-Api-Key", otherKey)` no longer replaces the client’s key: both keys go out. To send another key with one request, pass `option.WithAPIKey(otherKey)`.
  </Tab>

  <Tab title="PHP">
    `'extraHeaders' => ['X-Api-Key' => null]` no longer keeps the key off a request. To send a request with no credential, set `Authorization` to `null` instead, or remove it in a middleware if you did this for the whole client.

    `'extraHeaders' => ['X-Api-Key' => $otherKey]` no longer replaces the client’s key: both keys go out. To send another key with one request, set `Authorization` to `"Bearer {$otherKey}"`.
  </Tab>

  <Tab title="Ruby">
    `extra_headers: {"x-api-key" => nil}` no longer keeps the key off a request. Set `"authorization"` to `nil` instead. To send another key with one request, set `"authorization"` to `"Bearer #{other_key}"`, not `"x-api-key"`.
  </Tab>
</Tabs>

### A client holds one credential

An API key and an authentication token now share a header, so an SDK client holds one credential. With none passed in code, it follows the [credential precedence](https://platform.claude.com/docs/en/manage-claude/wif-reference#credential-precedence) order.

<Tabs exclude="shell">
  <Tab title="Python">
    In v1 a client that had both an API key and an authentication token sent both, each in its own header. Now the credential is one of `api_key`, `auth_token`, `credentials`, `config`, or `profile`.

    * **Pass at most one.** Two or more in the constructor, or in one `copy()` or `with_options()` call, raise `ValueError`. `None` doesn’t count. v1 raised `TypeError`, and only for two of `credentials`, `config`, and `profile`.
    * **The one you pass is the only one.** As in v1, the client does not look for another in the environment or on disk.
    * **With none passed, only the first of these that is set is used:** `ANTHROPIC_API_KEY`, `ANTHROPIC_AUTH_TOKEN`, the profile that `ANTHROPIC_PROFILE` names, the workload identity federation variables, the active profile on disk (the one the `active_config` file names, otherwise `default`). When both of the first two are set, the client logs a warning once. v1 used the active profile ahead of the federation variables when `ANTHROPIC_CONFIG_DIR` was set or an `active_config` file existed; set `ANTHROPIC_PROFILE` to keep using it.
    * **`copy()` and `with_options()` replace.** A credential you pass replaces the client’s own, whichever kind either one is. A base URL and headers that came from the old credential’s config or profile go with it, and the new credential’s are used. A base URL you passed stays.

    ```python
    client = Anthropic(api_key=key, auth_token=token)

    # Before: sent `X-Api-Key: <key>` and `Authorization: Bearer <token>`
    # After:  raises `ValueError`
    ```

    The platform clients keep their own rules. `AnthropicAWS` takes `auth_token` next to `api_key` without an error, and sends the key.

    The docstrings of `Anthropic.__init__` and `Anthropic.copy` in [`_client.py`](https://github.com/anthropics/anthropic-sdk-python/blob/main/src/anthropic/_client.py) have the details.

    If you relied on sending both, for example a token for a gateway and a key for the API behind it, pass the token as `auth_token` and set `X-Api-Key` in `default_headers`. Have the gateway remove its `Authorization` header before it forwards the request. The Claude API expects one credential for each request.
  </Tab>

  <Tab title="TypeScript">
    In v0 a client that had both an API key and an authentication token sent both, each in its own header. Now the credential is one of `apiKey`, `authToken`, `credentials`, `config`, or `profile`.

    * **Pass at most one.** Two or more in `new Anthropic()`, or in one `withOptions()` call, throw a `TypeError`. `null` and `undefined` don’t count.
    * **The one you pass is the only one.** The client does not look for another in the environment or on disk.
    * **With none passed, the first of these is used:** `ANTHROPIC_API_KEY`, `ANTHROPIC_AUTH_TOKEN`, the profile that `ANTHROPIC_PROFILE` names, the workload identity federation variables, the active profile on disk (the one the `active_config` file names, otherwise `default`). When both of the first two are set, the client logs a warning once. In v0 the active profile came before the federation variables. An `ANTHROPIC_PROFILE` that names a missing profile was skipped in v0, and now the first request throws an `AnthropicError`. `loadConfig()` with no argument follows the same order and throws the same error.
    * **`withOptions` replaces.** A credential you pass replaces the credential of the client you copy, so `client.withOptions({ authToken })` no longer needs `apiKey: null` next to it.
    * **A platform client takes only its platform’s credentials.** The AWS, Bedrock, and Foundry clients and `AnthropicVertex` throw an `AnthropicError` for a credential option they don’t authenticate with, as `AnthropicGoogleCloud` already did. On the AWS and Bedrock clients `apiKey: null` now clears the key, so the client signs with AWS credentials. `AnthropicBedrock` keeps its key in `client.apiKey`, where v0 kept it in `client.authToken`.

    ```typescript
    // Before: sent the API key and ignored `credentials`
    const client = new Anthropic({ apiKey, credentials });

    // After: the previous line throws a TypeError
    const client = new Anthropic({ credentials });
    ```
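
    The first three rules can be sketched as one function that names the source a client would use. This is a model for checking your own setup, not the SDK’s code. `credentialSource` and its `federationConfigured` flag (standing in for the workload identity federation variables) are hypothetical.

    ```typescript
    const CREDENTIAL_OPTIONS = ["apiKey", "authToken", "credentials", "config", "profile"] as const;
    type CredentialOptions = Partial<Record<(typeof CREDENTIAL_OPTIONS)[number], unknown>>;

    // Hypothetical helper: names the credential source under the rules above.
    function credentialSource(
      options: CredentialOptions,
      setVariables: ReadonlySet<string>, // names of the environment variables that are set
      federationConfigured: boolean // hypothetical: true if the federation variables are set
    ): string {
      // `!= null` skips both null and undefined.
      const passed = CREDENTIAL_OPTIONS.filter((key) => options[key] != null);
      if (passed.length > 1) {
        throw new TypeError(`Pass at most one credential, got: ${passed.join(", ")}`);
      }
      // A credential passed in code wins, and nothing else is read.
      if (passed.length === 1) return passed[0];

      for (const variable of ["ANTHROPIC_API_KEY", "ANTHROPIC_AUTH_TOKEN", "ANTHROPIC_PROFILE"]) {
        if (setVariables.has(variable)) return variable;
      }
      return federationConfigured ? "federation variables" : "active profile";
    }
    ```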

    The doc comments on `ClientOptions` in [`client.ts`](https://github.com/anthropics/anthropic-sdk-typescript/blob/main/src/client.ts) say how each option behaves, and the doc comment on each of those platform clients’ constructors lists the options it rejects.

    If you relied on sending both, for example a token for a gateway and a key for the API behind it, set `X-Api-Key` in `defaultHeaders` and keep `authToken`. Have the gateway remove its `Authorization` header before it forwards the request. The Claude API expects one credential for each request.
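
    On the gateway side, that step might look like the following sketch. It assumes that headers arrive as a plain object with lowercase names; `forwardHeaders` and `isValidToken` are hypothetical names for your gateway’s own code.

    ```typescript
    // Assumption: header names are already lowercase.
    type GatewayHeaders = Record<string, string | undefined>;

    // Hypothetical gateway step: checks the token, then returns the headers
    // without Authorization so that only X-Api-Key reaches the Claude API.
    function forwardHeaders(
      incoming: GatewayHeaders,
      isValidToken: (token: string) => boolean // hypothetical: your gateway's check
    ): GatewayHeaders {
      const { authorization, ...rest } = incoming;
      const match = /^Bearer (.+)$/i.exec(authorization ?? "");
      if (!match || !isValidToken(match[1])) {
        throw new Error("Gateway token rejected");
      }
      return rest;
    }
    ```

    The matching client options would be `{ authToken: token, defaultHeaders: { "X-Api-Key": apiKey } }`, with no `apiKey` option.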
  </Tab>

  <Tab title="C#">
    In v12 a client that had both an API key and an authentication token sent both, each in its own header. Now the credential is one of `ApiKey`, `AuthToken`, or `ClientOptions.Credentials`.

    * **Passing two is an error.** Setting a second one throws an `ArgumentException`. `null` doesn’t count, so to swap the credential in `ClientOptions` that you built yourself, set the old one to `null` first.
    * **Passing one uses it and ignores the environment.** No credential environment variable or profile on disk is read. In the same way, `AnthropicCredentials.Resolve(profile: "name")` now returns that profile’s credentials even when `ANTHROPIC_API_KEY` or `ANTHROPIC_AUTH_TOKEN` is set.
    * **Passing none uses the first match in the environment:** `ANTHROPIC_API_KEY`, `ANTHROPIC_AUTH_TOKEN`, `ANTHROPIC_PROFILE`, the workload identity federation variables, then the active profile on disk. An empty `ANTHROPIC_API_KEY` or `ANTHROPIC_AUTH_TOKEN` counts as unset. When both of the first two are set, a warning goes to stderr once. The client looks when it is first used, so an `ANTHROPIC_PROFILE` that doesn’t exist now throws from the first request instead of the constructor.
    * **`WithOptions` replaces.** A credential you pass in the modifier replaces the client’s, whichever kind that was, so `AuthToken = token` no longer needs `ApiKey = null` next to it. With none passed, the copy keeps the client’s credential, `BaseUrl`, and `ExtraHeaders`, even when the modifier returns new `ClientOptions`.

    ```csharp
    // Before: sent both, each in its own header
    AnthropicClient client = new() { ApiKey = apiKey, AuthToken = token };

    // After: the previous line throws an ArgumentException
    AnthropicClient client = new() { AuthToken = token };
    ```

    The XML docs on those three properties of [`ClientOptions`](https://github.com/anthropics/anthropic-sdk-csharp/blob/main/src/Anthropic/Core/ClientOptions.cs) have the details.

    Cloud platform clients keep the credentials they were built with. The Bedrock, Bedrock Mantle, Foundry, Google Cloud, and AWS clients and `AnthropicVertexClient` determine how to authenticate when you build them, and most of them use the `Authorization` header for it. The releases of these packages that depend on v13 ignore an `ApiKey` or `AuthToken` that you set through `WithOptions`. To use another key with `AnthropicAwsClient`, build a new client with `ApiKey` in `AwsClientOptions`.

    If you relied on sending both, for example a token for a gateway and a key for the API behind it, set `X-Api-Key` with `ExtraHeaders` and keep `AuthToken`. Have the gateway remove its `Authorization` header before it forwards the request. The Claude API expects one credential for each request.
  </Tab>

  <Tab title="Go">
    In v1 a client that had both an API key and an authentication token sent both, each in its own header. Now the credential comes from one of `option.WithAPIKey`, `option.WithAuthToken`, `option.WithConfig`, `option.WithProfile`, or `option.WithFederationTokenProvider`.

    * **Passing two of them to `anthropic.NewClient` is an error.** `NewClient` has no error return value, so every request the client makes fails with that error instead. `NewClient` already applies `anthropic.DefaultClientOptions()`, so don’t pass its result as well: the credential it finds in the environment then counts as one you passed.
    * **One of them is used as is.** No credential is read from the environment or from a profile on disk. In v1 `ANTHROPIC_API_KEY` and `ANTHROPIC_AUTH_TOKEN` took precedence over the last three options.
    * **With none of them, the first of these that is set is used,** in the same order as v1: `ANTHROPIC_API_KEY`, `ANTHROPIC_AUTH_TOKEN`, `ANTHROPIC_PROFILE`, the workload identity federation variables, the active profile on disk. When both of the first two are set, the SDK logs a warning once.
    * **One of them on a request replaces the client’s credential for that request,** so `option.WithAuthToken` no longer needs `option.WithHeaderDel("X-Api-Key")` next to it.

    ```go
    // Before: the API key was sent and a warning was logged
    client := anthropic.NewClient(
    	option.WithAPIKey(apiKey),
    	option.WithProfile("work"),
    )

    // After: every request the previous client makes fails, so pass the one you want
    client := anthropic.NewClient(option.WithAPIKey(apiKey))
    ```

    The warning that v1 logged in cases like this one is gone. `option.WithConfigQuiet`, which suppressed it, now behaves the same as `option.WithConfig` and is deprecated.

    The doc comments on `anthropic.NewClient` and `anthropic.DefaultClientOptions` in [`client.go`](https://github.com/anthropics/anthropic-sdk-go/blob/main/client.go) have the details.

    If you relied on sending both, for example a token for a gateway and a key for the API behind it, set `X-Api-Key` with `option.WithHeader` and keep `option.WithAuthToken`. Have the gateway remove its `Authorization` header before it forwards the request. The Claude API expects one credential for each request.

    `ANTHROPIC_CUSTOM_HEADERS` and `ANTHROPIC_WEBHOOK_SIGNING_KEY` now apply to every client that `anthropic.NewClient` builds. In v1 they were read only when neither the environment nor a profile on disk held a credential.
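
    A deployment that sets either variable may pick it up for the first time after the upgrade. This is a minimal sketch for checking an environment beforehand. The function name is hypothetical, and it assumes you run it in the same environment as your service:

    ```bash
    # Hypothetical helper: names each variable that is exported, without printing its value.
    list_newly_applied_vars() {
      for name in ANTHROPIC_CUSTOM_HEADERS ANTHROPIC_WEBHOOK_SIGNING_KEY; do
        # printenv exits with status 0 only when the variable is in the environment.
        if printenv "$name" >/dev/null; then
          echo "$name is set"
        fi
      done
    }

    # Usage: list_newly_applied_vars
    ```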
  </Tab>

  <Tab title="Java">
    In v2 a client that had both an API key and an authentication token sent both, each in its own header. The credential is one of `apiKey`, `authToken`, or `configurationProvider` on the `AnthropicOkHttpClient`, `AnthropicOkHttpClientAsync`, and `AnthropicBackend` builders.

    * **Set at most one.** With two on one builder, `build()` throws an `IllegalStateException` that names them. `null` or an empty `Optional` does not count.
    * **The one you set is the only one.** `fromEnv()`, whether you call it before or after setting the credential, takes no credential from the environment or from a profile on disk. In v2, a key or token that `fromEnv()` found could be sent in addition to the one you set, or instead of it.
    * **With none set, `fromEnv()` uses the first of these that it finds:** `ANTHROPIC_API_KEY`, `ANTHROPIC_AUTH_TOKEN`, `ANTHROPIC_PROFILE`, the workload identity federation variables, the active profile on disk. When both of the first two are set, a warning goes to `System.err` once. The `anthropic.apiKey` and `anthropic.authToken` system properties count as the environment. An empty key or token, in a variable or a system property, counts as unset. In v2, `fromEnv()` used the empty value as the key or token.

    ```java
    // Before: both were sent. In v3, build() throws an IllegalStateException
    AnthropicClient client = AnthropicOkHttpClient.builder()
        .apiKey(apiKey)
        .authToken(authToken)
        .build();

    // After
    AnthropicClient client = AnthropicOkHttpClient.builder()
        .apiKey(apiKey)
        .build();
    ```

    The documentation of `fromEnv()` on those builders has the details.

    If you relied on sending both, for example a token for a gateway and a key for the API behind it, set both headers yourself:

    ```java
    AnthropicClient client = AnthropicOkHttpClient.builder()
        .putHeader("Authorization", "Bearer " + gatewayToken)
        .putHeader("X-Api-Key", apiKey)
        .build();
    ```

    Have the gateway remove its `Authorization` header before it forwards the request. The Claude API expects one credential for each request.
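
    To test the gateway without the SDK, you can send it the same two headers by hand. This is a minimal sketch. `GATEWAY_URL`, `GATEWAY_TOKEN`, and the function name are hypothetical, and it assumes the gateway exposes the API’s paths unchanged:

    ```bash
    # Hypothetical: GATEWAY_URL and GATEWAY_TOKEN describe your own gateway.
    # Assumes the gateway forwards /v1/models to the Claude API.
    call_through_gateway() {
      # Authorization is for the gateway. X-Api-Key is for the API behind it.
      curl -sS "$GATEWAY_URL/v1/models" \
        -H "Authorization: Bearer $GATEWAY_TOKEN" \
        -H "X-Api-Key: $ANTHROPIC_API_KEY" \
        -H "anthropic-version: 2026-10-21"
    }

    # Usage: call_through_gateway
    ```

    Check the forwarded request on the gateway side: it should carry `X-Api-Key` and no `Authorization` header.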
  </Tab>

  <Tab title="PHP">
    Earlier versions sent both an API key and an authentication token when the client had both, each in its own header. `Anthropic\Client` takes one credential, from `apiKey`, `authToken`, or `credentials`:

    * Passing more than one of them throws `\InvalidArgumentException`. Only `null` counts as not passed. An empty string counts as passed, so `new Client(apiKey: '')` sends no credential.
    * Passing one uses it, and no credential is read from the environment or from a profile on disk. With `ANTHROPIC_API_KEY` set, `new Client(authToken: $token)` sends the token. Earlier versions sent the environment’s key with it.
    * Passing none uses the first of these that is set: `ANTHROPIC_API_KEY`, `ANTHROPIC_AUTH_TOKEN`, the profile named by `ANTHROPIC_PROFILE`, the workload identity federation variables, the active profile on disk (the one the `active_config` file names, otherwise `default`). Earlier versions used the active profile before the federation variables, and used no profile when there was no `active_config` file. They also skipped an `ANTHROPIC_PROFILE` that named a missing or invalid profile. In that case, `new Client()` now throws `Anthropic\Core\Exceptions\AnthropicException`.

    When no credential is passed and both `ANTHROPIC_API_KEY` and `ANTHROPIC_AUTH_TOKEN` are set, the client sends the key and its `authToken` property is empty. The first client built that way also writes a warning with `error_log()`, once for each process, which on a web server means once for each request: `Anthropic: ANTHROPIC_API_KEY and ANTHROPIC_AUTH_TOKEN are both set. Using ANTHROPIC_API_KEY.` To stop it, unset the variable you don’t use.

    ```php
    // Before: sent the key as X-Api-Key and the token as Authorization.
    // After: throws "Pass at most one of `apiKey`, `authToken`, or `credentials`. Received `apiKey`, `authToken`."
    $client = new Client(apiKey: $key, authToken: $token);
    ```

    If you relied on sending both, for example a token for a gateway and a key for the API behind it, pass the token as `authToken` and add `X-Api-Key` in a middleware like the one under [If a proxy or gateway reads `X-Api-Key`](https://platform.claude.com/docs/en/api/migration-2026-10-21#sdk-proxy-x-api-key), without the `withoutHeader` call. Have the gateway remove its `Authorization` header before it forwards the request. The Claude API expects one credential for each request.
  </Tab>

  <Tab title="Ruby">
    The credential arguments of `Anthropic::Client.new` are `api_key:`, `auth_token:`, `credentials:`, and `config:`. A `nil` argument counts as not passed. The platform clients keep their own rules.

    * **Two or more passed:** `Anthropic::Client.new` raises `ArgumentError`. Earlier versions raised only for `credentials:` with `config:`, and otherwise sent the key if there was one, or the token if not.
    * **One passed:** The client uses it, and does not fall back to a credential from the environment or from a profile on disk.
    * **None passed:** The client uses the first of these it finds: `ANTHROPIC_API_KEY`, `ANTHROPIC_AUTH_TOKEN`, `ANTHROPIC_PROFILE`, the workload identity federation variables, the active profile on disk. The order has not changed, but with both `ANTHROPIC_API_KEY` and `ANTHROPIC_AUTH_TOKEN` set, `client.auth_token` is now `nil`. An empty `ANTHROPIC_API_KEY` or `ANTHROPIC_AUTH_TOKEN` now counts as unset, where earlier versions let an empty `ANTHROPIC_API_KEY` hide the token and everything after it.

    When no credential is passed and both `ANTHROPIC_API_KEY` and `ANTHROPIC_AUTH_TOKEN` are set, the SDK also warns once for each process, on standard error through `Kernel#warn`: `Anthropic: ANTHROPIC_API_KEY and ANTHROPIC_AUTH_TOKEN are both set. Using ANTHROPIC_API_KEY.` Unset the variable you don’t use to silence it.

    ```ruby
    # Before: sent the key and ignored the token.
    # After: ArgumentError, "Pass at most one of `api_key:`, `auth_token:`, `credentials:`, or `config:`. Received `api_key:`, `auth_token:`."
    Anthropic::Client.new(api_key: api_key, auth_token: auth_token)

    # Pass the one you want sent.
    Anthropic::Client.new(api_key: api_key)
    ```
  </Tab>
</Tabs>
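
The Go, Java, PHP, and Ruby tabs list the same lookup order for a client that is passed no credential. The following sketch models that order so you can see which source an environment would likely supply. It is not SDK code, and the function name is hypothetical. It follows the Java and Ruby tabs in counting an empty key or token as unset, and it reports the last three sources together instead of inspecting them:

```bash
# Hypothetical model of the lookup order, not the SDK's implementation.
# As in the Java and Ruby tabs, an empty key or token counts as unset.
credential_source() {
  if [ -n "${ANTHROPIC_API_KEY:-}" ]; then
    # The key wins over the token. Report the overlap on standard error.
    if [ -n "${ANTHROPIC_AUTH_TOKEN:-}" ]; then
      echo "Both the key and the token are set. Unset the one you don't use." >&2
    fi
    echo "ANTHROPIC_API_KEY"
  elif [ -n "${ANTHROPIC_AUTH_TOKEN:-}" ]; then
    echo "ANTHROPIC_AUTH_TOKEN"
  else
    # Not inspected here: ANTHROPIC_PROFILE first, then federation variables, then the profile on disk.
    echo "ANTHROPIC_PROFILE, federation variables, or active profile"
  fi
}

# Usage: credential_source
```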

### Changes in one SDK or the CLI

These changes each affect one SDK or the CLI.

<Tabs exclude="shell:cURL, python, typescript">
  <Tab title="CLI">
    **`--api-key` and `--auth-token` are removed.** `ant` no longer takes an API key or authentication token as a flag value, because a value on the command line is visible in shell history and process listings. Both flags have printed a deprecation warning since v1.27.0. A command that still passes one stops with `flag provided but not defined`.

    | Removed | Use instead |
    | ----- | ----- |
    | `--api-key <key>` | `ANTHROPIC_API_KEY`, `--api-key-stdin`, or `ant auth login` |
    | `--auth-token <token>` | `ANTHROPIC_AUTH_TOKEN` or `--auth-token-stdin` |

    ```bash
    # Before
    ant --api-key "$KEY" models list

    # After, from the environment
    export ANTHROPIC_API_KEY="$KEY"
    ant models list

    # After, from a secret manager
    op read op://vault/anthropic/api-key | ant --api-key-stdin models list
    ```

    `--api-key-stdin` and `--auth-token-stdin` read all of standard input, so a command that uses one must take its request body from flags instead.

    `ant auth status`, the first-run prompt of `ant apply`, and the note about multiple authentication sources now call these credentials `ANTHROPIC_API_KEY` and `ANTHROPIC_AUTH_TOKEN`. Earlier versions printed `--api-key / ANTHROPIC_API_KEY` and `--auth-token / ANTHROPIC_AUTH_TOKEN`.
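
    One way to find scripts that need updating is to search for the removed flags. This is a minimal sketch, with a hypothetical function name and directory. It skips the `-stdin` flags, and it also matches scripts that look for the old `--api-key / ANTHROPIC_API_KEY` label:

    ```bash
    # Hypothetical helper: lists lines under a directory that use a removed flag.
    find_removed_flags() {
      # The flag must be followed by whitespace, "=", or the end of the line,
      # so --api-key-stdin and --auth-token-stdin do not match.
      grep -rnE -e '--(api-key|auth-token)([[:space:]=]|$)' "$1"
    }

    # Usage: find_removed_flags scripts
    ```

    Other tools can define flags with the same names, so review each match before you change it.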
  </Tab>

  <Tab title="C#">
    **A union’s `Type` is an enum.** In v12, the `Type` property of a union class, such as `ContentBlock.Type` or `RawMessageStreamEvent.Type`, was a `JsonElement`. In v13 it is an `ApiEnum<string, T>`, where `T` is a new enum with one member for each variant, such as `ContentBlockType`. A few unions are told apart by `Name` or `Command` instead, such as `BetaMemoryTool20250818Command.Command`, and those properties change in the same way. The `Type` of a variant class, such as `TextBlock.Type`, is still a `JsonElement`.

    ```csharp
    // Before
    if (block.Type.GetString() == "tool_use") { }

    // After
    if (block.Type.Value() == ContentBlockType.ToolUse) { }
    ```

    `block.Type.Raw()` returns the string, including one that this version of the SDK has no enum member for.

    **`IChatClient` ignores sampling options.** The `IChatClient` adapters (`AsIChatClient()`) now ignore `ChatOptions.Temperature`, `ChatOptions.TopK`, and `ChatOptions.TopP`. See [Sampling parameters are removed](https://platform.claude.com/docs/en/api/migration-2026-10-21#sampling-parameters).
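
    Code that sets these options still compiles, so the compiler won’t point you to it. A text search can list the candidates. This is a minimal sketch, with a hypothetical function name and directory:

    ```bash
    # Hypothetical helper: lists C# lines that assign a sampling option.
    find_sampling_options() {
      # "=" must not be followed by another "=", so comparisons are skipped.
      grep -rnE --include='*.cs' \
        '(^|[^A-Za-z0-9_])(Temperature|TopK|TopP)[[:space:]]*=([^=]|$)' "$1"
    }

    # Usage: find_sampling_options src
    ```

    The search matches any property with those names, so check that each match sets a `ChatOptions`.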
  </Tab>

  <Tab title="Go">
    **Go 1.25 or later is required.**
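
    To see whether a module already targets that version, you can read the `go` directive in its `go.mod` file. This is a minimal sketch with a hypothetical function name. It checks only the directive, so run `go version` to check the installed toolchain:

    ```bash
    # Hypothetical helper: exits with status 0 when the go directive is 1.25 or later.
    go_directive_ok() {
      awk '
        $1 == "go" {
          split($2, v, ".")
          # Adding 0 makes awk compare the parts as numbers.
          ok = (v[1] + 0 > 1 || (v[1] + 0 == 1 && v[2] + 0 >= 25))
        }
        END { exit !ok }
      ' "$1"
    }

    # Usage: go_directive_ok go.mod || echo "Raise the go directive to 1.25"
    ```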

    **`vertex.DefaultVersion` and `bedrock.DefaultVersion` are removed.**
  </Tab>

  <Tab title="Java">
    **Getters that now return an `Optional`.** `apiKey()` and `authToken()` on `AnthropicBackend` now return an `Optional<String>`, as `apiKey()` on `AwsBackend` and `BedrockMantleBackend` already did. In v2 each returned a `String`, which was `null` when `AnthropicBackend` had no credential of that kind.

    ```java
    // Before
    String apiKey = backend.apiKey();
    if (apiKey != null) {}

    // After
    Optional<String> apiKey = backend.apiKey();
    if (apiKey.isPresent()) {}
    ```

    These getters now return an `Optional` too. In v2 each returned the value itself, which was `null` when there was none:

    * `apiKey()` and `awsCredentialsProvider()` on `BedrockBackend`
    * `filename()` and `mimeType()` on `McpResourceFile`
    * `detail()` on `CredentialSource`
    * `body()` on `HttpRequest`
    * `resource()` on `FoundryBackend`, which was `getResource()`
    * `responseValidation()`, `timeout()`, `followRedirects()`, `fallbackState()`, and `openTelemetry()` on `RequestOptions`, which were `getResponseValidation()`, `getTimeout()`, `getFollowRedirects()`, `getFallbackState()`, and `getOpenTelemetry()`

    ```java
    // Before
    String filename = file.filename();
    if (filename != null) {}
    String resource = backend.getResource();

    // After
    Optional<String> filename = file.filename();
    if (filename.isPresent()) {}
    Optional<String> resource = backend.resource();
    ```
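
    Renamed getters and assignments to a `String` fail to compile, but a direct check such as `file.filename() != null` still compiles. Assuming these getters never return a `null` `Optional`, that check is now always true. This sketch, with a hypothetical function name and directory, lists such checks for the getters that kept their names:

    ```bash
    # Hypothetical helper: lists Java lines that compare one of these getters with null.
    find_null_checks() {
      getters='apiKey|authToken|awsCredentialsProvider|filename|mimeType|detail|body'
      grep -rnE --include='*.java' \
        "\.($getters)\(\)[[:space:]]*(==|!=)[[:space:]]*null" "$1"
    }

    # Usage: find_null_checks src/main/java
    ```

    It does not find a value that is stored in a `var` and checked on a later line, and it can match getters on unrelated classes.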

    `getBaseUrl()` on `FoundryBackend` is removed. Call `baseUrl()`, which returns the URL that requests go to. That is the base URL you set, or the one built from the resource, and it ends in `/anthropic`.

    `getBaseUrl()` on `AnthropicBackend` is removed too. Call `baseUrl()`, which returns the same value.

    **`HttpRequest` requires a base URL.** If you build an `HttpRequest` yourself, such as in a test of an interceptor, set its base URL. Without one, `build()` now throws an `IllegalStateException`. In v2 it returned a request whose `baseUrl()` was `null`. The requests that the SDK builds already had one.

    ```java
    // Before
    HttpRequest request = HttpRequest.builder()
        .method(HttpMethod.GET)
        .build();

    // After
    HttpRequest request = HttpRequest.builder()
        .method(HttpMethod.GET)
        .baseUrl("https://api.anthropic.com")
        .build();
    ```

    `baseUrl()` still returns a `String`, which is now never `null`. On the builder, `baseUrl(Optional<String>)` is removed and `baseUrl(String)` no longer accepts `null`.

    **Interceptors see `anthropic-version`.** The client now adds the default `anthropic-version` header before interceptors run. In v2, the backend added it after them. If your interceptor sets its own version, call `replaceHeaders`, because `putHeader` now adds a second value:

    ```java
    // Before
    request.toBuilder()
        .putHeader("anthropic-version", version)
        .build();

    // After
    request.toBuilder()
        .replaceHeaders("anthropic-version", version)
        .build();
    ```
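
    The `putHeader` call still compiles, so a search is one way to find it. This is a minimal sketch, with a hypothetical function name and directory. It assumes the header name is written as a string literal on the same line as the call:

    ```bash
    # Hypothetical helper: lists putHeader calls that set anthropic-version.
    find_version_put_header() {
      # -i because HTTP header names are case-insensitive.
      grep -rniE --include='*.java' \
        'putHeader\([[:space:]]*"anthropic-version"' "$1"
    }

    # Usage: find_version_put_header src/main/java
    ```

    The matches inside interceptors are the ones to switch to `replaceHeaders`.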
  </Tab>

  <Tab title="PHP">
    **Enum cases you pass are read back as their values.** `with()` and setters such as `withAllowedCallers()` still take an enum case or its value. Earlier versions stored a case as you passed it. v1 stores the case’s value, which is what the property types already declare. Objects that the SDK builds from a response don’t change, and the JSON that the SDK sends is the same. If you read a property back and compare it with a case, the comparison is now false and nothing throws. Compare it with the case’s value instead:

    ```php
    $tool = CodeExecutionTool20250825::with(allowedCallers: [AllowedCaller::DIRECT]);

    // Before
    in_array(AllowedCaller::DIRECT, $tool->allowedCallers, true);

    // After
    in_array(AllowedCaller::DIRECT->value, $tool->allowedCallers, true);
    ```
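
    Because nothing throws, a search can help you find the comparisons to review. This is a rough sketch, with a hypothetical function name and directory. It assumes enum cases are written in uppercase, like `AllowedCaller::DIRECT`:

    ```bash
    # Hypothetical helper: lists PHP lines that compare against an enum case.
    find_enum_comparisons() {
      # Assumption: cases look like ClassName::UPPER_CASE.
      enum_case='[A-Z][A-Za-z0-9_]*::[A-Z][A-Z0-9_]*'
      # The second grep drops lines that already use ->value.
      grep -rnE --include='*.php' \
        -e "in_array\($enum_case" \
        -e "[!=]==? *$enum_case" \
        -e "$enum_case *[!=]==?" "$1" |
        grep -v -e '->value'
    }

    # Usage: find_enum_comparisons src
    ```

    The pattern also matches class constants and your own enums, so change only the lines that read an SDK property.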
  </Tab>

  <Tab title="Ruby">
    **`Anthropic::VertexClient::DEFAULT_VERSION` and `Anthropic::BedrockClient::DEFAULT_VERSION` are removed.**
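
    Ruby raises `NameError` for a missing constant only when the line runs, so it can help to search for these before you deploy. This is a minimal sketch, with a hypothetical function name and directory:

    ```bash
    # Hypothetical helper: lists Ruby lines that reference a removed constant.
    find_removed_constants() {
      grep -rnE --include='*.rb' '(Vertex|Bedrock)Client::DEFAULT_VERSION' "$1"
    }

    # Usage: find_removed_constants lib
    ```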
  </Tab>
</Tabs>

### The license is Apache 2.0

Starting with the versions under [Switch to 2026-10-21](https://platform.claude.com/docs/en/api/migration-2026-10-21#upgrade), the SDKs and the CLI are licensed under the Apache License, Version 2.0. Earlier versions remain under the MIT License. No code changes are needed. If you track the licenses of your dependencies, update their entries.

* **TypeScript:** The platform packages (`@anthropic-ai/bedrock-sdk`, `@anthropic-ai/vertex-sdk`, `@anthropic-ai/foundry-sdk`, `@anthropic-ai/aws-sdk`, and `@anthropic-ai/google-cloud-sdk`) change license in their own 1.0.0 releases.
* **C#:** The other packages (`Anthropic.Bedrock`, `Anthropic.Vertex`, `Anthropic.Foundry`, `Anthropic.Aws`, `Anthropic.GoogleCloud`, and `Anthropic.Mcp`) change license in their own 1.0.0 releases.
* **Java:** The change covers every `com.anthropic` artifact.