---
title: Rate limits
url: https://platform.claude.com/docs/en/api/rate-limits
description: To mitigate misuse and manage capacity on the API, limits are in place on how much an organization can use the Claude API.
---

<Note>
  **[Claude Platform on AWS](https://platform.claude.com/docs/en/build-with-claude/claude-platform-on-aws):** The rate limits on this page apply to Claude Platform on AWS, but billing and limit management differ. For details, see [Rate limits and quotas on Claude Platform on AWS](https://platform.claude.com/docs/en/build-with-claude/claude-platform-on-aws#rate-limits-and-quotas). [Fast mode](https://platform.claude.com/docs/en/build-with-claude/fast-mode) is not available on Claude Platform on AWS.
</Note>

There are two types of limits:

1. **Spend limits** set a maximum monthly cost an organization can incur for API usage.
2. **Rate limits** set the maximum number of API requests and tokens an organization can use over a defined period of time.

The API enforces service-configured limits at the organization level. You can also set your own limits for your organization’s workspaces.

## About rate limits

* Limits are designed to prevent API abuse while minimizing the impact on common customer usage patterns.
* Limits are defined by **usage tier**. Organizations are placed on a tier automatically based on usage history and account standing and can move to a higher tier over time as they use the API.
* New organizations and organizations with limited usage history may start in the Evaluation tier, with limits below the standard limits shown on this page while account history is established. These starting limits are part of how Anthropic prevents fraud and abuse, and they increase automatically as your organization builds usage history.
* Limits are set at the organization level. You can see your organization’s tier and current limits on the [Rate limits](https://platform.claude.com/spending/rate-limits) page (`platform.claude.com/spending/rate-limits`) in the [Claude Console](https://platform.claude.com/). On Claude Models on Google Cloud (Anthropic managed) and Claude Platform on AWS, that page shows **Custom tier** for every organization, whatever its usage tier.
* You might hit rate limits over shorter time intervals. For instance, a rate of 60 requests per minute (RPM) might be enforced as 1 request per second. Short bursts of requests can exceed the limit and trigger rate limit errors.
* The limits on this page are the standard limits for each tier. If you need higher limits, see [Requesting higher limits](https://platform.claude.com/docs/en/api/rate-limits#requesting-higher-limits).
* The API enforces rate limits with the [token bucket algorithm](https://en.wikipedia.org/wiki/Token_bucket). Your capacity is replenished continuously up to your maximum limit, rather than being reset at fixed intervals.
* All limits described here represent maximum allowed usage, not guaranteed minimums. These limits are intended to reduce unintentional overspend and ensure fair distribution of resources among users.
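
The following minimal sketch shows how a token bucket can reject a short burst even when the per-minute average is under the limit. It illustrates the general algorithm, not the API’s implementation. The `TokenBucket` class is hypothetical, and the capacity of 1 is an assumption chosen to model 60 RPM enforced as 1 request per second.

```python
class TokenBucket:
    """Hypothetical token bucket, for illustration only."""

    def __init__(self, rate_per_minute: float, capacity: float) -> None:
        self.rate_per_second = rate_per_minute / 60
        self.capacity = capacity
        self.available = capacity  # The bucket starts full.
        self.updated_at = 0.0

    def try_acquire(self, cost: float, now: float) -> bool:
        # Refill in proportion to elapsed time, never above capacity.
        elapsed = now - self.updated_at
        refilled = self.available + elapsed * self.rate_per_second
        self.available = min(self.capacity, refilled)
        self.updated_at = now

        if cost > self.available:
            return False  # Not enough capacity: the request is rejected.
        self.available -= cost
        return True


# Assumption: capacity=1 models 60 RPM enforced as 1 request per second.
bucket = TokenBucket(rate_per_minute=60, capacity=1)
results = [bucket.try_acquire(cost=1, now=t) for t in (0.0, 0.5, 1.0)]
print(results)  # [True, False, True]
```

The request at 0.5 seconds fails because only half a unit of capacity has been replenished by then.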

## Spend limits

Each of the Start, Build, and Scale tiers carries a monthly spend cap. The cap is the maximum your organization can spend on the API each calendar month. You can view your organization’s monthly spend cap and set your own limit under [Spend limits in the Claude Console](https://platform.claude.com/spending/spend-limits) (`platform.claude.com/spending/spend-limits`).

| Usage tier | Monthly spend cap |
| ----- | ----- |
| Start | $500 USD |
| Build | $1,000 USD |
| Scale | $200,000 USD |

Organizations on the Custom tier have no monthly spend cap; limits are arranged with their account team.

The caps in the table also apply on the following platforms, even though the Claude Console shows **Custom tier** for every organization there. For what works differently, such as how spend is counted and how to raise the cap, see the section for your platform:

* [Spend limits on Claude Platform on AWS](https://platform.claude.com/docs/en/build-with-claude/claude-platform-on-aws#spend-limits)
* [Spend limits on Claude Models on Google Cloud (Anthropic managed)](https://platform.claude.com/docs/en/build-with-claude/claude-models-on-google-cloud/anthropic-managed#spend-limits)

### Reaching your spend cap

Once you reach your tier’s spend cap, API usage pauses until 00:00 UTC on the first day of the next month, unless you request a higher limit sooner. While usage is paused, API requests return HTTP 429:

```json wrap
{
  "type": "error",
  "error": {
    "type": "rate_limit_error",
    "message": "You have reached your API usage limits: your organization has crossed its monthly API usage threshold, set based on your organization's API tier. You will regain access on 2026-09-01 at 00:00 UTC.",
    "details": { "error_code": "enforced_spend_limit_reached" }
  },
  "request_id": "req_018EeWyXxfu5pfWkrYcMdjWG"
}
```

* The error type is `rate_limit_error`, the same as for a rate limit, but the response has no `retry-after` header. Retrying, including the SDK’s automatic retries, fails until access resumes.
* On the Messages API, `error.details.error_code` is `enforced_spend_limit_reached`. Use it to tell this response apart from a rate limit.
* Moving to a higher tier restores access; see [Requesting higher limits](https://platform.claude.com/docs/en/api/rate-limits#requesting-higher-limits).
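
As a minimal sketch, a client could check the error code before retrying. The helper name `is_spend_cap_error` is hypothetical, and the sketch assumes a Messages API response whose body is JSON in the shape shown above.

```python
import json


def is_spend_cap_error(status: int, body: str) -> bool:
    """Hypothetical helper: True if the response is the tier spend-cap 429."""
    if status != 429:
        return False
    error = json.loads(body).get("error", {})
    # Not every 429 response has an error code.
    details = error.get("details") or {}
    return details.get("error_code") == "enforced_spend_limit_reached"


body = json.dumps({
    "type": "error",
    "error": {
        "type": "rate_limit_error",
        "details": {"error_code": "enforced_spend_limit_reached"},
    },
})
print(is_spend_cap_error(429, body))  # True
```

When this returns `True`, stopping the job and alerting an operator is usually more useful than retrying.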

### Setting your own spend limit

You can also set your own spend limit below your tier’s cap to control costs:

<Steps>
  <Step title="Navigate to your spend limits">
    Go to [Spend limits in the Claude Console](https://platform.claude.com/spending/spend-limits) (`platform.claude.com/spending/spend-limits`).
  </Step>

  <Step title="Open the spend limit editor">
    Next to your organization’s **Monthly spend limit**, click **Adjust limit** or **Set limit**.
  </Step>

  <Step title="Adjust your spend limit">
    Enter a new value. Your spend limit cannot exceed your current tier’s cap.
  </Step>
</Steps>

When usage reaches a spend limit you set, requests return HTTP 400 with error type `invalid_request_error`. The message starts with `You have reached your specified API usage limits`, or `You have reached your specified workspace API usage limits` for a workspace limit, and states when access resumes. Raise or remove the limit to restore access sooner.

Limits on the [Claude Code workspace](https://platform.claude.com/docs/en/manage-claude/workspaces#claude-code-workspace) are checked separately: Claude Code requests over that workspace’s limit can instead receive a 429 that carries a `retry-after` header.
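
One way to recognize the 400 response for a limit you set is to match the message prefix. This is a sketch: the helper `custom_spend_limit_scope` and its return labels are hypothetical, and it assumes you have already parsed the `error` object from the response body.

```python
from typing import Optional

WORKSPACE_PREFIX = "You have reached your specified workspace API usage limits"
ORGANIZATION_PREFIX = "You have reached your specified API usage limits"


def custom_spend_limit_scope(status: int, error: dict) -> Optional[str]:
    """Hypothetical helper: report which self-set spend limit was reached."""
    if status != 400 or error.get("type") != "invalid_request_error":
        return None
    message = error.get("message", "")
    if message.startswith(WORKSPACE_PREFIX):
        return "workspace"
    if message.startswith(ORGANIZATION_PREFIX):
        return "organization"
    return None  # Some other invalid request.


error = {"type": "invalid_request_error", "message": WORKSPACE_PREFIX}
print(custom_spend_limit_scope(400, error))  # workspace
```

Matching on message text is more fragile than matching on an error code, so it suits logging and alerting better than critical control flow.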

## Rate limits

The rate limits for the Messages API are measured in requests per minute (RPM), input tokens per minute (ITPM), and output tokens per minute (OTPM) for each model class. If you exceed any of the rate limits, you get a [429 error](https://platform.claude.com/docs/en/api/errors) describing which rate limit was exceeded. When the response has a `retry-after` header, wait that many seconds before retrying.

<Note>
  A sharp increase in usage can also cause 429 errors. See [Ramp limits](https://platform.claude.com/docs/en/api/rate-limits#ramp-limits).
</Note>
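
If you call the API without an SDK, a retry loop that honors `retry-after` might look like the following sketch. `Response`, `send`, and `max_attempts` are hypothetical stand-ins for your HTTP client and retry policy, and header names are assumed to be lowercase.

```python
import time
from typing import Callable, Mapping, NamedTuple


class Response(NamedTuple):
    """Hypothetical stand-in for an HTTP client's response object."""

    status: int
    headers: Mapping[str, str]  # Assumption: lowercase header names.


def send_with_retry(
    send: Callable[[], Response],
    max_attempts: int = 5,
    sleep: Callable[[float], None] = time.sleep,
) -> Response:
    response = send()
    for _ in range(max_attempts - 1):
        retry_after = response.headers.get("retry-after")
        # Retry only a 429 that says how long to wait.
        if response.status != 429 or retry_after is None:
            break
        sleep(float(retry_after))
        response = send()
    return response


# Canned replies: one rate-limited response, then a success.
replies = iter([Response(429, {"retry-after": "2"}), Response(200, {})])
waits = []
final = send_with_retry(lambda: next(replies), sleep=waits.append)
print(final.status, waits)  # 200 [2.0]
```

A 429 without `retry-after`, such as the spend-cap response, is returned to the caller instead of being retried.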

OTPM limits apply in real time and count only the tokens that the model generates, so setting a higher `max_tokens` (Java, PHP: `maxTokens`; C#, Go: `MaxTokens`) value has no rate limit downside.

### Cache-aware ITPM

**The API’s default ITPM rate limits count only uncached input tokens.** When you use caching, your total input throughput can therefore exceed your ITPM limit.

ITPM rate limits are estimated at the beginning of each request, and the estimate is adjusted during the request to reflect the actual number of input tokens used.

Here’s what counts toward ITPM:

* `input_tokens` (tokens after the last cache breakpoint) ✓ **Count toward ITPM**
* `cache_creation_input_tokens` (tokens being written to cache) ✓ **Count toward ITPM**
* `cache_read_input_tokens` (tokens read from cache) ✗ **Do NOT count toward ITPM**

<Note>
  The `input_tokens` field counts only the tokens that appear **after your last cache breakpoint**, not all input tokens in your request. To calculate total input tokens:

  ```text wrap
  total_input_tokens = cache_read_input_tokens + cache_creation_input_tokens + input_tokens
  ```

  As a result, when you have cached content, `input_tokens` is typically much smaller than your total input. For example, with a 200k-token cached document and a 50-token user question, you’d see `input_tokens: 50` even though the total input is 200,050 tokens.

  For rate limit purposes, only `input_tokens` + `cache_creation_input_tokens` count toward your ITPM limit, making [prompt caching](https://platform.claude.com/docs/en/build-with-claude/prompt-caching) an effective way to increase your throughput.
</Note>
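
The following sketch applies both sums to the 200k-token document example, once for a request that writes the cache and once for a request that reads it. The helper names are hypothetical, and the token counts are assumed to be available as a plain dictionary.

```python
def total_input_tokens(usage: dict) -> int:
    """Hypothetical helper: every input token in the request."""
    return (
        usage["cache_read_input_tokens"]
        + usage["cache_creation_input_tokens"]
        + usage["input_tokens"]
    )


def itpm_tokens(usage: dict) -> int:
    """Hypothetical helper: only the tokens that count toward ITPM."""
    return usage["input_tokens"] + usage["cache_creation_input_tokens"]


cache_write = {
    "input_tokens": 50,
    "cache_creation_input_tokens": 200_000,
    "cache_read_input_tokens": 0,
}
cache_read = {
    "input_tokens": 50,
    "cache_creation_input_tokens": 0,
    "cache_read_input_tokens": 200_000,
}
print(total_input_tokens(cache_write), itpm_tokens(cache_write))  # 200050 200050
print(total_input_tokens(cache_read), itpm_tokens(cache_read))  # 200050 50
```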

**Example:** With a 2,000,000 ITPM limit and an 80 percent cache hit rate, you could effectively process 10,000,000 total input tokens per minute (2M uncached + 8M cached), because cached tokens don’t count toward your rate limit. Those cached tokens are billed at the [cache read rate](https://platform.claude.com/docs/en/build-with-claude/prompt-caching#pricing), a fraction of the base input price.
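
To generalize the arithmetic, divide the ITPM limit by the share of input tokens that are not read from the cache. This sketch assumes the hit rate is measured in tokens and stays steady, and it ignores RPM, OTPM, and ramp limits. The function name is hypothetical.

```python
def effective_input_tpm(itpm_limit: int, cache_hit_percent: int) -> int:
    """Hypothetical helper: total input tokens per minute the ITPM limit allows."""
    if not 0 <= cache_hit_percent < 100:
        raise ValueError("cache_hit_percent must be in the range 0 to 99")
    # Only the uncached share counts, so total = limit / uncached share.
    uncached_percent = 100 - cache_hit_percent
    return itpm_limit * 100 // uncached_percent


print(effective_input_tpm(2_000_000, 80))  # 10000000
print(effective_input_tpm(2_000_000, 50))  # 4000000
```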

To get the highest throughput within your rate limits, cache repeated content such as system instructions and prompts, large context documents, tool definitions, and conversation history; see [Prompt caching](https://platform.claude.com/docs/en/build-with-claude/prompt-caching) for guidance. With effective caching, you can substantially increase your actual throughput without raising your rate limits. Monitor your cache hit rate on the [Usage](https://platform.claude.com/spending/api-usage) page in the Claude Console to tune your caching strategy.

### Limits by model and tier

Each row in the following tables has its own RPM, ITPM, and OTPM limits. Models in the same row share those limits, including any [limit increase](https://platform.claude.com/docs/en/api/rate-limits#requesting-higher-limits) or [workspace rate limit](https://platform.claude.com/docs/en/api/rate-limits#setting-lower-limits-for-workspaces). Each model has its own [ramp limit](https://platform.claude.com/docs/en/api/rate-limits#ramp-limits), so move heavy traffic between models gradually.

<Tabs>
  <Tab title="Start tier">
    | Model | Maximum requests per minute (RPM) | Maximum input tokens per minute (ITPM) | Maximum output tokens per minute (OTPM) |
    | ----- | ----- | ----- | ----- |
    | Claude Fable 5.2 | 4,000 | 500,000 | 100,000 |
    | Claude Fable 5.1 and Claude Fable 5<sup>1</sup> | 4,000 | 500,000 | 100,000 |
    | Claude Opus 5.6 and Claude Opus 5.5 | 4,000 | 2,000,000 | 400,000 |
    | Claude Opus 5 | 1,000 | 2,000,000 | 400,000 |
    | Claude Opus 4.x<sup>2</sup> | 1,000 | 2,000,000 | 400,000 |
    | Claude Sonnet 5.6 and Claude Sonnet 5.5 | 4,000 | 2,000,000 | 400,000 |
    | Claude Sonnet 5 | 1,000 | 2,000,000 | 400,000 |
    | Claude Sonnet 4.6 | 1,000 | 2,000,000 | 400,000 |
    | Claude Haiku 5.5 | 4,000 | 2,000,000 | 400,000 |
    | Claude Haiku 4.5 | 1,000 | 2,000,000 | 400,000 |
  </Tab>

  <Tab title="Build tier">
    | Model | Maximum requests per minute (RPM) | Maximum input tokens per minute (ITPM) | Maximum output tokens per minute (OTPM) |
    | ----- | ----- | ----- | ----- |
    | Claude Fable 5.2 | 10,000 | 1,500,000 | 300,000 |
    | Claude Fable 5.1 and Claude Fable 5<sup>1</sup> | 10,000 | 1,500,000 | 300,000 |
    | Claude Opus 5.6 and Claude Opus 5.5 | 10,000 | 5,000,000 | 1,000,000 |
    | Claude Opus 5 | 5,000 | 5,000,000 | 1,000,000 |
    | Claude Opus 4.x<sup>2</sup> | 5,000 | 5,000,000 | 1,000,000 |
    | Claude Sonnet 5.6 and Claude Sonnet 5.5 | 10,000 | 5,000,000 | 1,000,000 |
    | Claude Sonnet 5 | 5,000 | 5,000,000 | 1,000,000 |
    | Claude Sonnet 4.6 | 5,000 | 5,000,000 | 1,000,000 |
    | Claude Haiku 5.5 | 10,000 | 5,000,000 | 1,000,000 |
    | Claude Haiku 4.5 | 5,000 | 5,000,000 | 1,000,000 |
  </Tab>

  <Tab title="Scale tier">
    | Model | Maximum requests per minute (RPM) | Maximum input tokens per minute (ITPM) | Maximum output tokens per minute (OTPM) |
    | ----- | ----- | ----- | ----- |
    | Claude Fable 5.2 | 13,000 | 4,000,000 | 800,000 |
    | Claude Fable 5.1 and Claude Fable 5<sup>1</sup> | 13,000 | 4,000,000 | 800,000 |
    | Claude Opus 5.6 and Claude Opus 5.5 | 13,000 | 10,000,000 | 2,000,000 |
    | Claude Opus 5 | 10,000 | 10,000,000 | 2,000,000 |
    | Claude Opus 4.x<sup>2</sup> | 10,000 | 10,000,000 | 2,000,000 |
    | Claude Sonnet 5.6 and Claude Sonnet 5.5 | 13,000 | 10,000,000 | 2,000,000 |
    | Claude Sonnet 5 | 10,000 | 10,000,000 | 2,000,000 |
    | Claude Sonnet 4.6 | 10,000 | 10,000,000 | 2,000,000 |
    | Claude Haiku 5.5 | 13,000 | 10,000,000 | 2,000,000 |
    | Claude Haiku 4.5 | 10,000 | 10,000,000 | 2,000,000 |
  </Tab>

  <Tab title="Custom tier">
    If you need limits higher than the Scale tier, contact sales through the [Rate limits](https://platform.claude.com/spending/rate-limits) page in the Claude Console. On Claude Models on Google Cloud (Anthropic managed) and Claude Platform on AWS, use **Request higher limits** on that page if you see it.
  </Tab>
</Tabs>

*<sup>1 The Claude Fable rows don’t cover Claude Mythos 5.2, Claude Mythos 5.1, or Claude Mythos 5, which share their own set of limits.</sup>*

*<sup>2 Claude Opus 4.x covers Claude Opus 4.8, Claude Opus 4.7, Claude Opus 4.6, and Claude Opus 4.5 ([deprecated on the Claude API](https://platform.claude.com/docs/en/about-claude/model-deprecations)).</sup>*

Rate limits are shared across all `inference_geo` (Java, PHP: `inferenceGeo`; C#, Go: `InferenceGeo`) values. Requests with `inference_geo: "us"` and `inference_geo: "global"` draw from the same rate limit pool.
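
If you track usage on the client side, these sharing rules suggest grouping by table row rather than by model or geography. The following sketch uses display names from the tables, not API model IDs. The row labels, helper name, and token counts are hypothetical.

```python
from collections import Counter

# Hypothetical labels for two of the table rows.
ROW_BY_MODEL = {
    "Claude Opus 5.6": "Opus 5.6 and 5.5",
    "Claude Opus 5.5": "Opus 5.6 and 5.5",
    "Claude Opus 5": "Opus 5",
}


def tokens_by_row(requests: list) -> Counter:
    """Hypothetical helper: sum ITPM tokens for each shared limit."""
    totals = Counter()
    for model, _inference_geo, tokens in requests:
        # The geography is ignored because all values share one pool.
        totals[ROW_BY_MODEL[model]] += tokens
    return totals


totals = tokens_by_row([
    ("Claude Opus 5.6", "us", 1_000),
    ("Claude Opus 5.5", "global", 2_000),
    ("Claude Opus 5", "us", 500),
])
print(totals["Opus 5.6 and 5.5"], totals["Opus 5"])  # 3000 500
```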

To see your current limits, go to the [Rate limits](https://platform.claude.com/spending/rate-limits) page in the Claude Console. To read your limits or set workspace limits in code, use the [Rate Limits API](https://platform.claude.com/docs/en/manage-claude/rate-limits-api).

### Ramp limits

A ramp limit caps how fast your organization’s token usage on a model can grow. After a sharp increase in usage, requests can return a 429 error even while you’re under your ITPM and OTPM rate limits. A burst of requests within a few seconds can also count as a sharp increase.

Your ramp limit is your organization’s highest per-minute usage of the model in the recent past, plus a step. Each minute you can go up to a step above that peak, so the limit rises as your successful usage grows. It stops rising at your rate limit. After a period of lower usage, the ramp limit comes back down. The limit never drops below a starting amount, even if you haven’t used the model recently.

* Ramp limits can apply to any model.
* Input tokens and output tokens are counted separately.
* [Fast mode](https://platform.claude.com/docs/en/build-with-claude/fast-mode) usage has its own ramp limits, separate from the ramp limits for standard-speed usage of the same model.
* As with [cache-aware ITPM](https://platform.claude.com/docs/en/api/rate-limits#cache-aware-itpm), tokens read from the cache don’t count toward a ramp limit. Uncached input tokens and tokens written to the cache do.
* The step and the starting amount vary by model and can change. The error message usually states your current ramp limit, the step, and your rate limit.
* The error type is `rate_limit_error`, the same as for a rate limit. On the Messages API, `error.details.error_code` is `ramp_limit_exceeded`. Use it to tell this response apart from a rate limit.
* The [Message Batches API](https://platform.claude.com/docs/en/api/rate-limits#message-batches-api) isn’t subject to ramp limits.
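
One reading of these rules is the recent peak plus a step, floored at the starting amount and capped at your rate limit. The following sketch models that reading and is not the API’s implementation. The function name, step, starting amount, and usage values are assumptions for illustration.

```python
def ramp_limit(
    recent_usage: list, step: int, starting_amount: int, rate_limit: int
) -> int:
    """Hypothetical model of a ramp limit, in tokens per minute."""
    peak = max(recent_usage, default=0)  # Highest recent per-minute usage.
    floored = max(starting_amount, peak + step)  # Never below the starting amount.
    return min(rate_limit, floored)  # Stops rising at the rate limit.


# Assumption: these values are made up; real ones vary by model.
params = {"step": 100_000, "starting_amount": 200_000, "rate_limit": 2_000_000}
print(ramp_limit([], **params))  # 200000
print(ramp_limit([300_000, 450_000], **params))  # 550000
print(ramp_limit([1_950_000], **params))  # 2000000
```

Because input and output tokens are counted separately, you would evaluate this once for each.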

If you get a 429 from a ramp limit:

* Wait at least the number of seconds in the `retry-after` header before retrying.
* Hold your traffic at a level where requests succeed, then increase it by at most one step per minute.
* Start scheduled or bulk jobs at a low rate and spread requests evenly, rather than sending everything at once.
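
For a bulk job, the last two steps could be planned as in this sketch: raise the per-minute budget by one step at a time, and space requests evenly within each minute. Both helpers and all values are hypothetical, and requests are assumed to be roughly the same size.

```python
from typing import Iterator


def ramp_schedule(start: int, step: int, target: int) -> Iterator[int]:
    """Hypothetical helper: yield one token budget per minute, up to target."""
    if step <= 0:
        raise ValueError("step must be positive")
    level = min(start, target)
    yield level
    while level < target:
        level = min(level + step, target)  # At most one step per minute.
        yield level


def seconds_between_requests(tokens_per_minute: int, tokens_per_request: int) -> float:
    """Hypothetical helper: even spacing that spends the budget over a minute."""
    return 60 * tokens_per_request / tokens_per_minute


# Assumption: illustrative values; take the real step from the error message.
schedule = list(ramp_schedule(start=200_000, step=100_000, target=450_000))
print(schedule)  # [200000, 300000, 400000, 450000]
print(seconds_between_requests(schedule[0], 10_000))  # 3.0
```

The schedule should advance only while requests succeed. After a 429, hold at the last level that worked.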

### Message Batches API

The Message Batches API has its own set of rate limits, which are shared across all models. These include a requests per minute (RPM) limit across all of its endpoints and a limit on the number of batch requests that can be in the processing queue at the same time. A “batch request” is a single request within a Message Batch. A Message Batch can contain thousands of batch requests, each of which counts toward the queue limit. A batch request stays in the processing queue until the model has successfully processed it.

<Tabs>
  <Tab title="Start tier">
    | Maximum requests per minute (RPM) | Maximum batch requests in processing queue | Maximum batch requests per batch |
    | ----- | ----- | ----- |
    | 1,000 | 200,000 | 100,000 |
  </Tab>

  <Tab title="Build tier">
    | Maximum requests per minute (RPM) | Maximum batch requests in processing queue | Maximum batch requests per batch |
    | ----- | ----- | ----- |
    | 2,000 | 300,000 | 100,000 |
  </Tab>

  <Tab title="Scale tier">
    | Maximum requests per minute (RPM) | Maximum batch requests in processing queue | Maximum batch requests per batch |
    | ----- | ----- | ----- |
    | 4,000 | 500,000 | 100,000 |
  </Tab>

  <Tab title="Custom tier">
    If you need limits higher than the Scale tier, contact sales through the [Rate limits](https://platform.claude.com/spending/rate-limits) page in the Claude Console. On Claude Models on Google Cloud (Anthropic managed) and Claude Platform on AWS, use **Request higher limits** on that page if you see it.
  </Tab>
</Tabs>
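
The queue limit and the per-batch limit together determine how much work you can submit at once. This sketch uses the Start tier values. The helper name and the pending and queued counts are hypothetical, and it considers only these two request-count limits.

```python
def next_batch_sizes(
    pending: int, queued: int, max_queue: int, max_per_batch: int
) -> list:
    """Hypothetical helper: sizes of the batches that fit in the queue now."""
    # Submit no more than the free space in the processing queue.
    room = min(pending, max(max_queue - queued, 0))
    full_batches, remainder = divmod(room, max_per_batch)
    return [max_per_batch] * full_batches + ([remainder] if remainder else [])


# Assumption: 250,000 requests are waiting and 50,000 are already queued.
sizes = next_batch_sizes(
    pending=250_000, queued=50_000, max_queue=200_000, max_per_batch=100_000
)
print(sizes)  # [100000, 50000]
```

The remaining 100,000 requests wait until earlier batch requests leave the queue.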

### Managed Agents

[Claude Managed Agents](https://platform.claude.com/docs/en/managed-agents/overview) endpoints are rate-limited for each organization. These limits are separate from the Messages API rate limits described earlier on this page.

| Operation | Limit |
| ----- | ----- |
| Create endpoints (for example, agents, sessions, and environments) | 300 requests per minute |
| Read endpoints (for example, retrieve, list, and stream) | 1,200 requests per minute |

### Files API

[Files API](https://platform.claude.com/docs/en/build-with-claude/files) requests have their own per-organization limit, shared across upload, list, retrieve, download, and delete operations and separate from the Messages API limits described earlier on this page. See [Files API rate limits](https://platform.claude.com/docs/en/build-with-claude/files#rate-limits) for the current value.

### Fast mode rate limits

[Fast mode](https://platform.claude.com/docs/en/build-with-claude/fast-mode) requests (`speed: "fast"`) have their own rate limits, separate from standard rate limits. These limits apply to every [model with fast mode](https://platform.claude.com/docs/en/build-with-claude/fast-mode#feature-availability). Fast mode is in research preview for Claude Opus 5. When you exceed a fast mode rate limit, the API returns a 429 error with a `retry-after` header.

Some models have a default fast mode rate limit, so you don’t need to request fast mode access for them. For those models and the usage tiers that qualify, see [Rate limits for fast mode](https://platform.claude.com/docs/en/build-with-claude/fast-mode#rate-limits).

Claude Opus 5.6 and Claude Opus 5.5 share one fast mode rate limit on [platforms where both have fast mode](https://platform.claude.com/docs/en/build-with-claude/fast-mode#feature-availability).

To see your limits, go to the [Rate limits](https://platform.claude.com/spending/rate-limits) page in the Claude Console. To track your usage against them, read the [`anthropic-fast-*` response headers](https://platform.claude.com/docs/en/build-with-claude/fast-mode#rate-limits).

### Monitoring your rate limits in the Console

You can monitor your rate limit usage on the [Usage](https://platform.claude.com/spending/api-usage) page of the [Claude Console](https://platform.claude.com/).

In addition to token and request charts, the **Usage** page provides two rate limit charts. Use them to see how much headroom you have to grow, identify when you might be hitting peak use, decide what rate limits to request, and find ways to improve your caching rates. The charts show the following metrics for a given rate limit (for example, for each model):

* The **Rate Limit - Input Tokens** chart includes:

  * Hourly maximum uncached input tokens per minute
  * Your current input tokens per minute rate limit
  * The cache rate for your input tokens (that is, the percentage of input tokens read from the cache)

* The **Rate Limit - Output Tokens** chart includes:

  * Hourly maximum output tokens per minute
  * Your current output tokens per minute rate limit

## Requesting higher limits

To request higher rate limits or a higher monthly spend cap, use **Request tier increase** on the [Rate limits](https://platform.claude.com/spending/rate-limits) page in the Claude Console. Anthropic support can also raise limits; for urgent needs, contact [Anthropic support](https://support.claude.com).

<Note>
  **[Claude Platform on AWS](https://platform.claude.com/docs/en/build-with-claude/claude-platform-on-aws):** On the **Rate limits** page, the button for rate limits and the spend cap is **Request higher limits**. To use it, you need the [Admin role](https://platform.claude.com/docs/en/build-with-claude/claude-platform-on-aws#signing-in) in the Claude Console and the `ListAccountRateLimitIncreaseRequests` and `CreateAccountRateLimitIncreaseRequest` IAM actions. For what to include, who can’t use the button, and other ways to ask, see [Rate limits and quotas on Claude Platform on AWS](https://platform.claude.com/docs/en/build-with-claude/claude-platform-on-aws#rate-limits-and-quotas).
</Note>

To request higher limits on Claude Models on Google Cloud (Anthropic managed), see [Rate limits on Claude Models on Google Cloud (Anthropic managed)](https://platform.claude.com/docs/en/build-with-claude/claude-models-on-google-cloud/anthropic-managed#rate-limits).

## Setting lower limits for workspaces

To protect workspaces in your organization from overuse, you can set spend and rate limits for each [workspace](https://platform.claude.com/docs/en/manage-claude/workspaces).

Say your organization’s limit for a model is 2,000,000 input tokens per minute, and you limit one workspace to 1,500,000. That leaves 500,000 of your organization’s limit for the other workspaces, plus whatever that workspace doesn’t use:

| Limited workspace uses | Left for other workspaces |
| ----- | ----- |
| 1,500,000 (its limit) | 500,000 |
| 1,000,000 | 1,000,000 |
| 0 | 2,000,000 |
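
The table follows from a single subtraction, sketched here with a hypothetical helper. It assumes only one workspace has a limit and that its usage is capped at that limit.

```python
def left_for_others(org_limit: int, workspace_limit: int, demand: int) -> int:
    """Hypothetical helper: ITPM left after the limited workspace's usage."""
    used = min(demand, workspace_limit)  # Usage can't exceed the workspace limit.
    return org_limit - used


left = [
    left_for_others(2_000_000, 1_500_000, demand)
    for demand in (1_800_000, 1_000_000, 0)
]
print(left)  # [500000, 1000000, 2000000]
```

Even when the limited workspace tries to use 1,800,000, the other workspaces keep 500,000.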

Workspace limits can’t raise your organization’s limits. For the rules and steps, see [Setting workspace limits](https://platform.claude.com/docs/en/manage-claude/workspaces#setting-workspace-limits). Spend limits are not available for the default workspace on Claude Models on Google Cloud (Anthropic managed) or Claude Platform on AWS. Per-workspace rate limit configuration is not available on Claude Platform on AWS.

To read your current organization and workspace rate limits or set workspace rate limits programmatically, use the [Rate Limits API](https://platform.claude.com/docs/en/manage-claude/rate-limits-api).

## Response headers

The API response includes headers that show the rate limit being enforced, your remaining capacity, and when the limit is fully replenished.

The following headers are returned:

| Header | Description |
| ----- | ----- |
| `retry-after` | The number of seconds to wait until you can retry the request. Earlier retries might fail. Not every 429 carries it; the spend-cap 429 never does (see [Reaching your spend cap](https://platform.claude.com/docs/en/api/rate-limits#reaching-your-spend-cap)). |
| `anthropic-ratelimit-requests-limit` | The maximum number of requests allowed within any rate limit period. |
| `anthropic-ratelimit-requests-remaining` | The number of requests remaining before being rate limited. |
| `anthropic-ratelimit-requests-reset` | The time when the request rate limit is fully replenished, provided in RFC 3339 format. |
| `anthropic-ratelimit-tokens-limit` | The maximum number of tokens allowed within any rate limit period. |
| `anthropic-ratelimit-tokens-remaining` | The number of tokens remaining (rounded to the nearest thousand) before being rate limited. |
| `anthropic-ratelimit-tokens-reset` | The time when the token rate limit is fully replenished, provided in RFC 3339 format. |
| `anthropic-ratelimit-input-tokens-limit` | The maximum number of input tokens allowed within any rate limit period. |
| `anthropic-ratelimit-input-tokens-remaining` | The number of input tokens remaining (rounded to the nearest thousand) before being rate limited. |
| `anthropic-ratelimit-input-tokens-reset` | The time when the input token rate limit is fully replenished, provided in RFC 3339 format. |
| `anthropic-ratelimit-output-tokens-limit` | The maximum number of output tokens allowed within any rate limit period. |
| `anthropic-ratelimit-output-tokens-remaining` | The number of output tokens remaining (rounded to the nearest thousand) before being rate limited. |
| `anthropic-ratelimit-output-tokens-reset` | The time when the output token rate limit is fully replenished, provided in RFC 3339 format. |
| `anthropic-priority-input-tokens-limit` | The maximum number of Priority Tier input tokens allowed within any rate limit period. (Priority Tier only) |
| `anthropic-priority-input-tokens-remaining` | The number of Priority Tier input tokens remaining (rounded to the nearest thousand) before being rate limited. (Priority Tier only) |
| `anthropic-priority-input-tokens-reset` | The time when the Priority Tier input token rate limit is fully replenished, provided in RFC 3339 format. (Priority Tier only) |
| `anthropic-priority-output-tokens-limit` | The maximum number of Priority Tier output tokens allowed within any rate limit period. (Priority Tier only) |
| `anthropic-priority-output-tokens-remaining` | The number of Priority Tier output tokens remaining (rounded to the nearest thousand) before being rate limited. (Priority Tier only) |
| `anthropic-priority-output-tokens-reset` | The time when the Priority Tier output token rate limit is fully replenished, provided in RFC 3339 format. (Priority Tier only) |

The `anthropic-ratelimit-tokens-*` headers display the values for the most restrictive limit currently in effect. For instance, if you have exceeded the workspace per-minute token limit, the headers contain the workspace per-minute token rate limit values. If workspace limits do not apply, the headers return the total tokens remaining, where total is the sum of input and output tokens. To see which workspace a request counted against, read the `anthropic-workspace-id` [response header](https://platform.claude.com/docs/en/api/overview#response-headers), which carries the ID of the workspace that your API key or access token resolved to.
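
A client could use these headers to slow down before it receives a 429. The following is a minimal sketch: the helper names and header values are hypothetical, and it assumes the headers are present and keyed by lowercase name.

```python
from datetime import datetime, timezone
from typing import Mapping


def fraction_remaining(headers: Mapping[str, str], kind: str) -> float:
    """Hypothetical helper. `kind` is, for example, "requests" or "input-tokens"."""
    prefix = f"anthropic-ratelimit-{kind}"
    return int(headers[f"{prefix}-remaining"]) / int(headers[f"{prefix}-limit"])


def seconds_until_full(headers: Mapping[str, str], kind: str, now: datetime) -> float:
    """Hypothetical helper: seconds until the limit is fully replenished."""
    raw = headers[f"anthropic-ratelimit-{kind}-reset"]
    # Before Python 3.11, fromisoformat doesn't accept a trailing "Z".
    reset = datetime.fromisoformat(raw.replace("Z", "+00:00"))
    return max((reset - now).total_seconds(), 0.0)


# Assumption: made-up header values for illustration.
headers = {
    "anthropic-ratelimit-input-tokens-limit": "2000000",
    "anthropic-ratelimit-input-tokens-remaining": "500000",
    "anthropic-ratelimit-input-tokens-reset": "2026-08-15T12:00:30Z",
}
now = datetime(2026, 8, 15, 12, 0, 0, tzinfo=timezone.utc)
print(fraction_remaining(headers, "input-tokens"))  # 0.25
print(seconds_until_full(headers, "input-tokens", now))  # 30.0
```

Because capacity is replenished continuously, you don’t need to wait for the reset time before sending a request that fits in the remaining capacity.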