---
title: Service tiers
url: https://platform.claude.com/docs/en/api/service-tiers
description: Different tiers of service allow you to balance availability, performance, and predictable costs based on your application's needs.
featureMetadata:
  status: stable
  supportedModels:
    - claude-fable-5
    - claude-haiku-4-5-20251001
    - claude-opus-4-8
    - claude-opus-4-7
    - claude-opus-4-6
    - claude-sonnet-4-6
    - claude-opus-4-5-20251101
  supportedPlatforms:
    Claude API: stable
---

<Warning>
  Service tiers are legacy.
</Warning>

<Warning>
  Priority Tier capacity commitments are no longer available for purchase. Organizations with an existing commitment can continue to use Priority Tier through their contract end date, and this page remains available as a reference for them. If you need guaranteed capacity, [contact sales](https://claude.com/contact-sales).
</Warning>

Anthropic offers three service tiers:

* **Priority Tier:** Available only to organizations with an existing capacity commitment
* **Standard:** Default tier for both piloting and scaling everyday use cases
* **Batch:** Best for asynchronous workflows that can wait for results or that benefit from running outside your normal capacity

## Standard tier

The standard tier is the default service tier for all API requests. The API handles these requests alongside all other requests, with best-effort availability.

## Priority Tier

The API prioritizes requests in this tier over all other requests. This prioritization helps minimize ["server overloaded" errors](https://platform.claude.com/docs/en/api/errors#http-errors), even during peak times.

For more information, see [Existing Priority Tier commitments](https://platform.claude.com/docs/en/api/service-tiers#existing-priority-tier-commitments).

## How requests get assigned tiers

When handling a request, Anthropic decides to assign a request to Priority Tier in the following scenarios:

* Your organization has sufficient Priority Tier capacity **input** tokens per minute
* Your organization has sufficient Priority Tier capacity **output** tokens per minute

Anthropic counts usage against Priority Tier capacity as follows:

**Input tokens**

* Cache reads count as 0.1 tokens per token read from the cache
* Cache writes count as 1.25 tokens per token written to the cache with a 5-minute TTL
* Cache writes count as 2.00 tokens per token written to the cache with a 1-hour TTL
* For [US-only inference](https://platform.claude.com/docs/en/manage-claude/data-residency) (`inference_geo: "us"`) requests on Claude 4.6 and later models, input tokens count as 1.1 tokens per token
* All other input tokens count as 1 token per token

**Output tokens**

* For [US-only inference](https://platform.claude.com/docs/en/manage-claude/data-residency) (`inference_geo: "us"`) requests on Claude 4.6 and later models, output tokens count as 1.1 tokens per token
* All other output tokens count as 1 token per token

If your organization doesn't have sufficient Priority Tier capacity for a request, the request proceeds at standard tier.

<Note>
  These burndown rates reflect the relative pricing of each token type. For example, US-only inference is priced at 1.1x on Claude 4.6 and later models, so each token consumed with `inference_geo: "us"` draws down 1.1 tokens from your Priority Tier capacity.
</Note>
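
The following minimal sketch applies these burndown rates to estimate how much Priority Tier capacity one request without US-only inference consumes. The function and its parameter names are hypothetical.

```python
from decimal import Decimal

# Burndown rates per token, as listed on this page.
CACHE_READ = Decimal("0.1")
CACHE_WRITE_5M = Decimal("1.25")
CACHE_WRITE_1H = Decimal("2.00")


def priority_burndown(
    *,
    uncached_input: int = 0,
    cache_read: int = 0,
    cache_write_5m: int = 0,
    cache_write_1h: int = 0,
    output: int = 0,
) -> tuple[Decimal, Decimal]:
    """Hypothetical helper: return (input, output) capacity drawn down."""
    input_cost = (
        uncached_input
        + cache_read * CACHE_READ
        + cache_write_5m * CACHE_WRITE_5M
        + cache_write_1h * CACHE_WRITE_1H
    )
    output_cost = Decimal(output)
    return input_cost, output_cost


input_cost, output_cost = priority_burndown(
    uncached_input=1000, cache_read=10000, cache_write_5m=2000, output=500
)
print(input_cost, output_cost)  # 4500.00 500
```

In this example, 13,000 input tokens draw down only 4,500 tokens of input capacity because most of them are cache reads.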

<Note>
  Requests assigned Priority Tier pull from both the Priority Tier capacity and the regular rate limits. If servicing the request would exceed the rate limits, the request is declined.
</Note>
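
The assignment rules in this section can be sketched as a small decision function. This is a simplified mental model, not Anthropic's implementation: the function and parameter names are hypothetical.

```python
def assign_tier(
    has_priority_capacity: bool,
    within_rate_limits: bool,
) -> str:
    """Hypothetical model of tier assignment for service_tier="auto"."""
    # Regular rate limits apply even when Priority Tier capacity is available.
    if not within_rate_limits:
        return "declined"
    if has_priority_capacity:
        return "priority"
    # Not enough committed capacity: fall back to standard tier.
    return "standard"


print(assign_tier(True, True))  # priority
print(assign_tier(False, True))  # standard
print(assign_tier(True, False))  # declined
```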

## Using service tiers

You can control which service tiers can be used for a request by setting the `service_tier` parameter:

<CodeGroup>
  ```bash cURL
  curl https://api.anthropic.com/v1/messages \
    -H "x-api-key: $ANTHROPIC_API_KEY" \
    -H "anthropic-version: 2026-10-21" \
    -H "content-type: application/json" \
    -d '{
      "model": "claude-opus-4-8",
      "max_tokens": 1024,
      "messages": [{"role": "user", "content": "Hello, Claude!"}],
      "service_tier": "auto"
    }'
  ```

  ```bash CLI
  ant messages create <<'YAML'
  model: claude-opus-4-8
  max_tokens: 1024
  messages:
    - role: user
      content: Hello, Claude!
  service_tier: auto  # Automatically use Priority Tier when available, fall back to standard
  YAML
  ```

  ```python Python
  import anthropic

  client = anthropic.Anthropic()

  message = client.messages.create(
      model="claude-opus-4-8",
      max_tokens=1024,
      messages=[{"role": "user", "content": "Hello, Claude!"}],
      service_tier="auto",  # Automatically use Priority Tier when available, fall back to standard
  )
  print(message.usage.service_tier)
  ```

  ```typescript TypeScript
  import Anthropic from "@anthropic-ai/sdk";

  const client = new Anthropic();

  const message = await client.messages.create({
    model: "claude-opus-4-8",
    max_tokens: 1024,
    messages: [{ role: "user", content: "Hello, Claude!" }],
    service_tier: "auto" // Automatically use Priority Tier when available, fall back to standard
  });
  console.log(message.usage.service_tier);
  ```

  ```csharp C#
  using Anthropic;
  using Anthropic.Models.Messages;

  AnthropicClient client = new();

  var message = await client.Messages.Create(new MessageCreateParams
  {
      Model = Model.ClaudeOpus4_8,
      MaxTokens = 1024,
      Messages = [new UserMessageParam { Content = "Hello, Claude!" }],
      ServiceTier = ServiceTier.Auto, // Automatically use Priority Tier when available, fall back to standard
  });
  Console.WriteLine(message.Usage.ServiceTier);
  ```

  ```go Go
  package main

  import (
  	"context"
  	"fmt"
  	"log"

  	"github.com/anthropics/anthropic-sdk-go/v2"
  )

  func main() {
  	client := anthropic.NewClient()

  	message, err := client.Messages.New(context.TODO(), anthropic.MessageNewParams{
  		Model:     anthropic.ModelClaudeOpus4_8,
  		MaxTokens: 1024,
  		Messages: []anthropic.MessageParam{
  			anthropic.NewUserMessage(anthropic.NewTextBlock("Hello, Claude!")),
  		},
  		// Automatically use Priority Tier when available, fall back to standard
  		ServiceTier: anthropic.MessageNewParamsServiceTierAuto,
  	})
  	if err != nil {
  		log.Fatal(err)
  	}
  	fmt.Println(message.Usage.ServiceTier)
  }
  ```

  ```java Java
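  import com.anthropic.client.AnthropicClient;
  import com.anthropic.client.okhttp.AnthropicOkHttpClient;
  import com.anthropic.models.messages.Message;
  import com.anthropic.models.messages.MessageCreateParams;
  import com.anthropic.models.messages.Model;

  void main() {
      AnthropicClient client = AnthropicOkHttpClient.fromEnv();

      MessageCreateParams params = MessageCreateParams.builder()
          .model(Model.CLAUDE_OPUS_4_8)
          .maxTokens(1024L)
          .addUserMessage("Hello, Claude!")
          // Automatically use Priority Tier when available, fall back to standard
          .serviceTier(MessageCreateParams.ServiceTier.AUTO)
          .build();

      Message message = client.messages().create(params);
      IO.println(message.usage().serviceTier().orElseThrow());
  }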
  ```

  ```php PHP
  <?php
  require 'vendor/autoload.php';

  use Anthropic\Client;
  use Anthropic\Messages\Model;

  $client = new Client();

  $message = $client->messages->create(
      model: Model::CLAUDE_OPUS_4_8,
      maxTokens: 1024,
      messages: [['role' => 'user', 'content' => 'Hello, Claude!']],
      serviceTier: 'auto', // Automatically use Priority Tier when available, fall back to standard
  );
  echo $message->usage->serviceTier;
  ```

  ```ruby Ruby
  require "anthropic"

  client = Anthropic::Client.new

  message = client.messages.create(
    model: Anthropic::Model::CLAUDE_OPUS_4_8,
    max_tokens: 1024,
    messages: [{ role: "user", content: "Hello, Claude!" }],
    service_tier: :auto # Automatically use Priority Tier when available, fall back to standard
  )
  puts(message.usage.service_tier)
  ```

  ```rust Rust
  let client = Client::from_env()?;

  let question = MessageParam::user("Hello, Claude!");
  let params = MessageCreateParams::builder()
      .model(Model::ClaudeOpus4_8)
      .max_tokens(1024)
      .messages([question])
      // Automatically use Priority Tier when available, fall back to standard
      .service_tier(MessageCreateServiceTier::Auto)
      .build();
  let message = client.messages().create(params).await?;
  if let Some(service_tier) = message.usage.service_tier {
      println!("{service_tier}");
  }
  ```
</CodeGroup>

The `service_tier` parameter accepts the following values:

* `"auto"` (default) - Uses Priority Tier capacity if available and falls back to standard tier capacity if not
* `"standard_only"` - Uses only standard tier capacity, which is useful if you don't want a request to consume your Priority Tier capacity
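
One way to use these values is to reserve Priority Tier capacity for latency-sensitive traffic and send background work as `"standard_only"`. The following is a minimal sketch of that policy; `build_params` and the `user_facing` flag are hypothetical names, not part of the SDK.

```python
from typing import Any


def build_params(prompt: str, user_facing: bool) -> dict[str, Any]:
    """Hypothetical helper: build Messages API parameters for one prompt."""
    return {
        "model": "claude-opus-4-8",
        "max_tokens": 1024,
        "messages": [{"role": "user", "content": prompt}],
        # Assumed policy: only user-facing traffic may draw on Priority Tier.
        "service_tier": "auto" if user_facing else "standard_only",
    }


chat_params = build_params("Hello, Claude!", user_facing=True)
background_params = build_params("Summarize this log.", user_facing=False)
print(chat_params["service_tier"])  # auto
print(background_params["service_tier"])  # standard_only
```

With the Python SDK, you could then pass the result as `client.messages.create(**chat_params)`.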

The response `usage` object also includes the service tier assigned to the request:

```json
{
  "usage": {
    "input_tokens": 410,
    "cache_creation_input_tokens": 0,
    "cache_read_input_tokens": 0,
    "output_tokens": 585,
    "service_tier": "priority"
  }
}
```

Check `usage.service_tier` to confirm which tier handled the request.
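
For example, you could tally this field across responses to see how often requests fall back. The following sketch assumes you have the raw JSON response bodies and that fallback requests report `"standard"`; the helper name and sample bodies are hypothetical.

```python
import json
from collections import Counter


def count_tiers(response_bodies: list[str]) -> Counter:
    """Hypothetical helper: count responses by usage.service_tier."""
    return Counter(
        json.loads(body)["usage"]["service_tier"] for body in response_bodies
    )


# Illustrative bodies, trimmed to the one field this sketch reads.
# Assumption: fallback requests report "standard".
bodies = [
    '{"usage": {"service_tier": "priority"}}',
    '{"usage": {"service_tier": "priority"}}',
    '{"usage": {"service_tier": "priority"}}',
    '{"usage": {"service_tier": "standard"}}',
]
tiers = count_tiers(bodies)
fallback_rate = tiers["standard"] / sum(tiers.values())
print(f"{fallback_rate:.0%}")  # 25%
```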

When you send `service_tier="auto"` for a model covered by a Priority Tier commitment, these response headers report your limit, remaining capacity, and reset time:

```text wrap
anthropic-priority-input-tokens-limit: 10000
anthropic-priority-input-tokens-remaining: 9618
anthropic-priority-input-tokens-reset: 2025-01-12T23:11:59Z
anthropic-priority-output-tokens-limit: 10000
anthropic-priority-output-tokens-remaining: 6000
anthropic-priority-output-tokens-reset: 2025-01-12T23:12:21Z
```

The presence of these headers tells you whether your request was eligible for Priority Tier, even if it exceeded your Priority Tier limit.
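
The following minimal sketch reads these headers and treats their absence as "not eligible." The `PriorityBudget` class and `parse_priority_headers` function are hypothetical, and the sketch assumes lowercase header names.

```python
from collections.abc import Mapping
from dataclasses import dataclass
from datetime import datetime
from typing import Optional


@dataclass
class PriorityBudget:
    """Hypothetical container for one token type's Priority Tier state."""

    limit: int
    remaining: int
    reset: datetime


def parse_priority_headers(
    headers: Mapping[str, str], kind: str
) -> Optional[PriorityBudget]:
    """Return the budget for kind ("input" or "output"), or None if absent."""
    prefix = f"anthropic-priority-{kind}-tokens-"
    if any(prefix + name not in headers for name in ("limit", "remaining", "reset")):
        return None  # Headers absent: treat the request as not eligible.
    # Replace "Z" so fromisoformat also works before Python 3.11.
    reset = headers[prefix + "reset"].replace("Z", "+00:00")
    return PriorityBudget(
        limit=int(headers[prefix + "limit"]),
        remaining=int(headers[prefix + "remaining"]),
        reset=datetime.fromisoformat(reset),
    )


sample_headers = {
    "anthropic-priority-input-tokens-limit": "10000",
    "anthropic-priority-input-tokens-remaining": "9618",
    "anthropic-priority-input-tokens-reset": "2025-01-12T23:11:59Z",
}
budget = parse_priority_headers(sample_headers, "input")
if budget is not None:
    print(budget.remaining)  # 9618
```

To inspect the headers on a live request, add `-i` to the cURL command, or use your SDK's raw response option.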

## Existing Priority Tier commitments

A Priority Tier commitment consists of:

* A number of input tokens per minute
* A number of output tokens per minute
* A commitment duration (1, 3, 6, or 12 months)
* A specific model version

Priority Tier targets 99.5 percent uptime with prioritized computational resources. Requests beyond your committed capacity automatically fall back to standard tier.
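
To estimate when traffic starts to fall back, you can compare a typical request against both committed limits. The following rough sketch uses a hypothetical `Commitment` class with illustrative numbers borrowed from the sample response and headers on this page. It assumes uniform request sizes, a 1:1 burndown rate, and a simple per-minute budget.

```python
from dataclasses import dataclass


@dataclass(frozen=True)
class Commitment:
    """Hypothetical record of the four parts of a commitment."""

    model: str
    input_tokens_per_minute: int
    output_tokens_per_minute: int
    months: int

    def priority_requests_per_minute(self, input_cost: int, output_cost: int) -> int:
        # Assumption: every request has the same (positive) cost, so the
        # tighter of the two limits caps Priority Tier throughput.
        return min(
            self.input_tokens_per_minute // input_cost,
            self.output_tokens_per_minute // output_cost,
        )


commitment = Commitment("claude-opus-4-8", 10000, 10000, months=3)
print(commitment.priority_requests_per_minute(410, 585))  # 17
```

Under these assumptions, output is the binding limit: input capacity would cover 24 such requests per minute, but output capacity covers only 17.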

### Supported models

For the models that support Priority Tier, see [Availability](https://platform.claude.com/docs/en/api/service-tiers#feature-availability).

## Availability

Service tiers are available on select models.

### API support

* **[Messages API](https://platform.claude.com/docs/en/build-with-claude/working-with-messages)**: Priority Tier requires an existing commitment, which is no longer sold. With a commitment, requests use Priority Tier by default; set `service_tier` to `"standard_only"` to use only standard capacity.
* **[Managed Agents](https://platform.claude.com/docs/en/managed-agents/overview)**: Not available.

#### Claude API

| API | Status | Models |
| ----- | ----- | ----- |
| [Messages API](https://platform.claude.com/docs/en/build-with-claude/working-with-messages) | Available | [Claude Fable 5](https://platform.claude.com/docs/en/models/fable-5/overview), [Claude Opus 4.8](https://platform.claude.com/docs/en/models/opus-4-8/overview), [Claude Opus 4.7](https://platform.claude.com/docs/en/models/opus-4-7/overview), [Claude Opus 4.6](https://platform.claude.com/docs/en/models/opus-4-6/overview), [Claude Opus 4.5](https://platform.claude.com/docs/en/models/opus-4-5/overview), [Claude Sonnet 4.6](https://platform.claude.com/docs/en/models/sonnet-4-6/overview), [Claude Haiku 4.5](https://platform.claude.com/docs/en/models/haiku-4-5/overview) |