---
title: Files
url: https://platform.claude.com/docs/en/api/files
---

# Files

## Upload File

**POST** `/v1/files`

Uploads a file and returns its metadata.

### Headers

- `"anthropic-version": optional string`

  The version of the Claude API you want to use.

  Read more in [versioning and version history](https://platform.claude.com/docs/en/api/versioning?sdk=http).

- `"anthropic-workspace-id": optional string`

  Optional header to select the Workspace for this request. The value is a Workspace ID (for example, `wrkspc_011CZkZaBF1tNoB5wlCeusgy`).

  Only needed for credentials that can act on more than one Workspace. A credential that belongs to a specific Workspace may omit it; if sent, it must match that Workspace.
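
Because the workspace header is only sometimes needed, a script can add it conditionally. The following is a minimal sketch: the `files_api` helper and the `ANTHROPIC_WORKSPACE_ID` variable are hypothetical names chosen for illustration, and the other headers mirror the curl examples on this page.

```bash
# Hypothetical helper: call an endpoint and send the workspace header only when
# ANTHROPIC_WORKSPACE_ID (an assumed variable name) is set and non-empty.
files_api() {
  local endpoint="$1"
  shift
  if [ -n "${ANTHROPIC_WORKSPACE_ID:-}" ]; then
    # Append the header to any extra curl arguments the caller passed.
    set -- "$@" -H "anthropic-workspace-id: $ANTHROPIC_WORKSPACE_ID"
  fi
  curl -sS "https://api.anthropic.com$endpoint" \
    -H 'anthropic-version: 2026-10-21' \
    -H "Authorization: Bearer $ANTHROPIC_API_KEY" \
    "$@"
}
```

For example, `files_api /v1/files -F 'file=@/path/to/file'` would work unchanged for both single-Workspace and multi-Workspace credentials.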

### Body parameters (form-data)

- `file: file`

  The file to upload. Only the final path component of the part's `filename` is kept; an absent or empty `filename` is replaced with `unnamed` plus the extension for the file's stored `mime_type`, when known.

  format: binary

- `expires_in_seconds: optional number`

  Seconds from upload until the file expires and its bytes become permanently unavailable. Must be between 3600 (one hour) and 7776000 (ninety days).

  minimum: 3600, maximum: 7776000
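
One way to send both form fields is sketched below, checking the documented range locally before making the request. The function name `upload_with_expiry` is hypothetical, and the sketch assumes the file path contains no `;` or `,`, which curl treats specially in `-F` values.

```bash
# Hypothetical helper: upload a file that expires after the given number of seconds.
upload_with_expiry() {
  local file="$1" seconds="$2"
  # Reject anything that is not a non-negative integer.
  case "$seconds" in
    '' | *[!0-9]*)
      echo "expires_in_seconds must be an integer" >&2
      return 1
      ;;
  esac
  # Documented bounds: 3600 (one hour) to 7776000 (ninety days).
  if [ "$seconds" -lt 3600 ] || [ "$seconds" -gt 7776000 ]; then
    echo "expires_in_seconds must be between 3600 and 7776000" >&2
    return 1
  fi
  # -F makes curl send multipart/form-data. Assumes the path has no ';' or ','.
  curl -sS https://api.anthropic.com/v1/files \
    -H 'anthropic-version: 2026-10-21' \
    -H "Authorization: Bearer $ANTHROPIC_API_KEY" \
    -F "file=@$file" \
    -F "expires_in_seconds=$seconds"
}
```

For a thirty-day lifetime, `upload_with_expiry ./document.pdf $((30 * 24 * 60 * 60))` sends `expires_in_seconds=2592000`.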

### Returns

- `FileMetadata object`

  - `type: "file"`

    Object type.

    For files, this is always `"file"`.

  - `id: string`

    Unique object identifier.

    The format and length of IDs may change over time.

  - `created_at: string`

    RFC 3339 datetime string representing when the file was created.

    format: date-time

  - `filename: string`

    Original filename of the uploaded file.

    minLength: 1, maxLength: 500

  - `mime_type: string`

    MIME type of the file.

    minLength: 1, maxLength: 255

  - `size_bytes: number`

    Size of the file in bytes.

    minimum: 0

  - `downloadable: optional boolean`

    Whether the file can be downloaded.

    default: false

  - `expires_at: optional string or null`

    RFC 3339 datetime string representing when the file will expire and become unavailable for download. Null if the file does not expire. For files uploaded with `expires_in_seconds`, this is the upload time plus that value.

    format: date-time
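
The relationship between `expires_in_seconds` and `expires_at` can be checked with a little date arithmetic. This sketch assumes GNU `date`, treats `created_at` as the upload time, and drops fractional seconds; the function name `expected_expires_at` is hypothetical.

```bash
# Hypothetical helper: add expires_in_seconds ($2) to created_at ($1).
# Assumes GNU date and that created_at equals the upload time.
expected_expires_at() {
  local created_epoch
  created_epoch=$(date -u -d "$1" +%s) || return 1
  date -u -d "@$((created_epoch + $2))" +%Y-%m-%dT%H:%M:%SZ
}

# 2592000 seconds is thirty days.
expected_expires_at 2025-04-15T18:37:24.100435Z 2592000
# prints 2025-05-15T18:37:24Z
```

In practice, prefer the `expires_at` value returned by the API over a locally computed one.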

### Errors

In addition to the codes below, any method can return the general [HTTP errors](https://platform.claude.com/docs/en/api/errors?sdk=http).

Each code below is the value of `error.details.error_code` in the response body.

- `claude_code_key_creator_not_member` (HTTP status 400)

  The API key belongs to the Claude Code workspace, and the user who created it is no longer a member of the organization or of that workspace.

- `cmek_key_disabled` (HTTP status 400)

  The workspace's customer-managed encryption key is disabled or revoked. Re-enable the key, then retry.

- `cmek_key_network_blocked` (HTTP status 400)

  The key management service's network access controls blocked the request to the workspace's customer-managed encryption key. The key itself may be healthy.

- `organization_on_hold` (HTTP status 400)

  Anthropic has disabled the organization for trust and safety reasons. An organization disabled for any other reason, such as billing, does not get this code. `appeal_url`, when present, is where the organization can appeal.

- `storage_quota_exceeded` (HTTP status 400)

  The organization's file storage quota is exhausted. Delete files to free up space, then retry the upload.
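
Since every code above shares HTTP status 400, a client has to read `error.details.error_code` to tell them apart. A minimal sketch follows; `suggest_action` is a hypothetical name, the messages are illustrative, and the `sed` pattern assumes `error_code` appears once in the body (a JSON parser is more robust).

```bash
# Hypothetical helper: read an error response body on stdin and print a next step.
suggest_action() {
  local code
  # Assumes a single "error_code" key, with key and value on the same line.
  code=$(sed -n 's/.*"error_code"[[:space:]]*:[[:space:]]*"\([^"]*\)".*/\1/p')
  case "$code" in
    storage_quota_exceeded)
      echo "delete files, then retry the upload" ;;
    cmek_key_disabled)
      echo "re-enable the encryption key, then retry" ;;
    cmek_key_network_blocked)
      echo "check the key management service's network access controls" ;;
    organization_on_hold)
      echo "see appeal_url, if present" ;;
    claude_code_key_creator_not_member)
      echo "the key's creator is no longer a member of the organization or of the Claude Code workspace" ;;
    *)
      echo "no file-specific code; see the general HTTP errors" ;;
  esac
}
```

Most of these errors appear to need an action outside the request, so retrying immediately is unlikely to help.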

### Example

```bash
curl https://api.anthropic.com/v1/files \
    -H 'Content-Type: multipart/form-data' \
    -H 'anthropic-version: 2026-10-21' \
    -H "Authorization: Bearer $ANTHROPIC_API_KEY" \
    -F 'file=@/path/to/file'
```

#### Response (200)

```json
{
  "id": "file_011CNha8iCJcU1wXNR6q4V8w",
  "created_at": "2025-04-15T18:37:24.100435Z",
  "filename": "document.pdf",
  "mime_type": "application/pdf",
  "size_bytes": 102400,
  "type": "file",
  "downloadable": false,
  "expires_at": "2025-05-15T18:37:24.100435Z"
}
```

### Example (Claude Platform on AWS)

```bash
curl https://aws-external-anthropic.$AWS_REGION.api.aws/v1/files \
    -H 'Content-Type: multipart/form-data' \
    -H 'anthropic-version: 2026-10-21' \
    -H "Authorization: Bearer $ANTHROPIC_AWS_API_KEY" \
    -H "anthropic-workspace-id: $ANTHROPIC_AWS_WORKSPACE_ID" \
    -F 'file=@/path/to/file'
```

### Example (Google Cloud, Anthropic managed)

```bash
curl https://claude.googleapis.com/v1/projects/$ANTHROPIC_GOOGLE_CLOUD_PROJECT/locations/global/workspaces/$ANTHROPIC_GOOGLE_CLOUD_WORKSPACE_ID/invoke/v1/files \
    -H 'Content-Type: multipart/form-data' \
    -H 'anthropic-version: 2026-10-21' \
    -H "Authorization: Bearer $(gcloud auth application-default print-access-token)" \
    -F 'file=@/path/to/file'
```

### Example (Microsoft Foundry)

```bash
curl https://$ANTHROPIC_FOUNDRY_RESOURCE.services.ai.azure.com/anthropic/v1/files \
    -H 'Content-Type: multipart/form-data' \
    -H 'anthropic-version: 2026-10-21' \
    -H "api-key: $ANTHROPIC_FOUNDRY_API_KEY" \
    -F 'file=@/path/to/file'
```

## List Files

**GET** `/v1/files`

Lists file metadata, either page by page or for a specific set of file IDs.

### Query parameters

- `"ids[]": optional array of string`

  Restrict the result set to Files whose `id` is in this list. At most 100 entries (after de-duplication). Mutually exclusive with `page` and `limit`. When supplied, the response is always a single page (`next_page` is null). IDs that do not resolve to a visible File, including IDs of deleted Files, are silently omitted.

- `limit: optional number`

  Number of items to return per page.

  Defaults to `20`. Ranges from `1` to `1000`.

  default: 20, minimum: 1, maximum: 1000

- `page: optional string`

  Opaque page cursor returned in a prior list response's `next_page`. Prefixed `page_`.
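
To look up several known files in one request, the sketch below repeats the `ids[]` parameter once per ID and omits `page` and `limit`. It assumes the array is encoded as repeated query parameters; the function name `list_files_by_id` is hypothetical.

```bash
# Hypothetical helper: fetch metadata for up to 100 file IDs in one request.
list_files_by_id() {
  local count="$#" id
  # Stricter than the API, which counts IDs after de-duplication.
  if [ "$count" -eq 0 ] || [ "$count" -gt 100 ]; then
    echo "pass between 1 and 100 file IDs" >&2
    return 1
  fi
  # Assumes repeated parameters; %5B%5D is the URL-encoded form of [].
  for id in "$@"; do
    set -- "$@" --data-urlencode "ids%5B%5D=$id"
  done
  shift "$count" # Drop the raw IDs, keeping only the curl arguments.
  # -G sends the data as a query string on a GET request.
  curl -sS -G https://api.anthropic.com/v1/files \
    -H 'anthropic-version: 2026-10-21' \
    -H "Authorization: Bearer $ANTHROPIC_API_KEY" \
    "$@"
}
```

Because unresolved IDs are omitted silently, compare the returned IDs with the requested ones to detect missing files.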

### Headers

- `"anthropic-version": optional string`

  The version of the Claude API you want to use.

  Read more in [versioning and version history](https://platform.claude.com/docs/en/api/versioning?sdk=http).

- `"anthropic-workspace-id": optional string`

  Optional header to select the Workspace for this request. The value is a Workspace ID (for example, `wrkspc_011CZkZaBF1tNoB5wlCeusgy`).

  Only needed for credentials that can act on more than one Workspace. A credential that belongs to a specific Workspace may omit it; if sent, it must match that Workspace.

### Returns

- `data: array of FileMetadata`

  List of file metadata objects.

  - `type: "file"`

    Object type.

    For files, this is always `"file"`.

  - `id: string`

    Unique object identifier.

    The format and length of IDs may change over time.

  - `created_at: string`

    RFC 3339 datetime string representing when the file was created.

    format: date-time

  - `filename: string`

    Original filename of the uploaded file.

    minLength: 1, maxLength: 500

  - `mime_type: string`

    MIME type of the file.

    minLength: 1, maxLength: 255

  - `size_bytes: number`

    Size of the file in bytes.

    minimum: 0

  - `downloadable: optional boolean`

    Whether the file can be downloaded.

    default: false

  - `expires_at: optional string or null`

    RFC 3339 datetime string representing when the file will expire and become unavailable for download. Null if the file does not expire. For files uploaded with `expires_in_seconds`, this is the upload time plus that value.

    format: date-time

- `next_page: optional string or null`

  Opaque cursor for the next page. Supply as `?page=` to fetch the next page; null when there are no more results.
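
Cursor pagination can be sketched as a loop that feeds each `next_page` value back in as `page` until it is null. The function name `list_all_file_ids` is hypothetical, and the `grep` and `sed` patterns stand in for a JSON parser by assuming each key and its value share a line.

```bash
# Hypothetical helper: print the ID of every file, one per line.
list_all_file_ids() {
  local page='' body
  while :; do
    # The page parameter is sent only after the first request.
    body=$(curl -sS --fail -G https://api.anthropic.com/v1/files \
      -H 'anthropic-version: 2026-10-21' \
      -H "Authorization: Bearer $ANTHROPIC_API_KEY" \
      --data-urlencode 'limit=1000' \
      ${page:+--data-urlencode "page=$page"}) || return 1
    # Assumes each key and its value are on the same line.
    printf '%s\n' "$body" |
      grep -o '"id"[[:space:]]*:[[:space:]]*"[^"]*"' | cut -d '"' -f 4
    # A null next_page does not match the quoted pattern, leaving page empty.
    page=$(printf '%s\n' "$body" |
      sed -n 's/.*"next_page"[[:space:]]*:[[:space:]]*"\([^"]*\)".*/\1/p')
    [ -n "$page" ] || break
  done
}
```

The cursor is opaque, so the loop passes it back unchanged rather than parsing it. Using the maximum `limit` of 1000 keeps the number of requests low.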

### Errors

In addition to the codes below, any method can return the general [HTTP errors](https://platform.claude.com/docs/en/api/errors?sdk=http).

Each code below is the value of `error.details.error_code` in the response body.

- `claude_code_key_creator_not_member` (HTTP status 400)

  The API key belongs to the Claude Code workspace, and the user who created it is no longer a member of the organization or of that workspace.

- `cmek_key_disabled` (HTTP status 400)

  The workspace's customer-managed encryption key is disabled or revoked. Re-enable the key, then retry.

- `cmek_key_network_blocked` (HTTP status 400)

  The key management service's network access controls blocked the request to the workspace's customer-managed encryption key. The key itself may be healthy.

- `organization_on_hold` (HTTP status 400)

  Anthropic has disabled the organization for trust and safety reasons. An organization disabled for any other reason, such as billing, does not get this code. `appeal_url`, when present, is where the organization can appeal.

### Example

```bash
curl https://api.anthropic.com/v1/files \
    -H 'anthropic-version: 2026-10-21' \
    -H "Authorization: Bearer $ANTHROPIC_API_KEY"
```

#### Response (200)

```json
{
  "data": [
    {
      "id": "file_011CNha8iCJcU1wXNR6q4V8w",
      "created_at": "2025-04-15T18:37:24.100435Z",
      "filename": "document.pdf",
      "mime_type": "application/pdf",
      "size_bytes": 102400,
      "type": "file",
      "downloadable": false,
      "expires_at": "2025-05-15T18:37:24.100435Z"
    }
  ],
  "next_page": "next_page"
}
```

### Example (Claude Platform on AWS)

```bash
curl https://aws-external-anthropic.$AWS_REGION.api.aws/v1/files \
    -H 'anthropic-version: 2026-10-21' \
    --aws-sigv4 "aws:amz:$AWS_REGION:aws-external-anthropic" \
    --user "$AWS_ACCESS_KEY_ID:$AWS_SECRET_ACCESS_KEY" \
    -H "x-amz-security-token: $AWS_SESSION_TOKEN" \
    -H "anthropic-workspace-id: $ANTHROPIC_AWS_WORKSPACE_ID"
```

### Example (Google Cloud, Anthropic managed)

```bash
curl https://claude.googleapis.com/v1/projects/$ANTHROPIC_GOOGLE_CLOUD_PROJECT/locations/global/workspaces/$ANTHROPIC_GOOGLE_CLOUD_WORKSPACE_ID/invoke/v1/files \
    -H 'anthropic-version: 2026-10-21' \
    -H "Authorization: Bearer $(gcloud auth application-default print-access-token)"
```

### Example (Microsoft Foundry)

```bash
curl https://$ANTHROPIC_FOUNDRY_RESOURCE.services.ai.azure.com/anthropic/v1/files \
    -H 'anthropic-version: 2026-10-21' \
    -H "api-key: $ANTHROPIC_FOUNDRY_API_KEY"
```

## Download File

**GET** `/v1/files/{file_id}/content`

Downloads the content of a file. Files with `downloadable: false` cannot be downloaded.

### Path parameters

- `file_id: string`

  ID of the File.

### Headers

- `"anthropic-version": optional string`

  The version of the Claude API you want to use.

  Read more in [versioning and version history](https://platform.claude.com/docs/en/api/versioning?sdk=http).

- `"anthropic-workspace-id": optional string`

  Optional header to select the Workspace for this request. The value is a Workspace ID (for example, `wrkspc_011CZkZaBF1tNoB5wlCeusgy`).

  Only needed for credentials that can act on more than one Workspace. A credential that belongs to a specific Workspace may omit it; if sent, it must match that Workspace.

### Errors

In addition to the codes below, any method can return the general [HTTP errors](https://platform.claude.com/docs/en/api/errors?sdk=http).

Each code below is the value of `error.details.error_code` in the response body.

- `claude_code_key_creator_not_member` (HTTP status 400)

  The API key belongs to the Claude Code workspace, and the user who created it is no longer a member of the organization or of that workspace.

- `cmek_key_disabled` (HTTP status 400)

  The workspace's customer-managed encryption key is disabled or revoked. Re-enable the key, then retry.

- `cmek_key_network_blocked` (HTTP status 400)

  The key management service's network access controls blocked the request to the workspace's customer-managed encryption key. The key itself may be healthy.

- `file_not_downloadable` (HTTP status 400)

  The file has `downloadable: false`. Only files generated by a tool, such as the code execution tool, can be downloaded.

- `organization_on_hold` (HTTP status 400)

  Anthropic has disabled the organization for trust and safety reasons. An organization disabled for any other reason, such as billing, does not get this code. `appeal_url`, when present, is where the organization can appeal.

- `file_expired` (HTTP status 404)

  The file's `expires_at` has passed, so its content is no longer available.
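
When a download fails with one of these errors, curl would otherwise save the JSON error body under the target filename. The sketch below writes to a temporary path and keeps it only on success. It assumes a successful download returns HTTP 200; the function name `download_file` and the `.part` suffix are hypothetical.

```bash
# Hypothetical helper: save file content ($1) to a destination path ($2).
download_file() {
  local file_id="$1" dest="$2" tmp="$2.part" http_status
  # The body goes to the temporary file; only the status code is captured.
  http_status=$(curl -sS "https://api.anthropic.com/v1/files/$file_id/content" \
    -H 'anthropic-version: 2026-10-21' \
    -H "Authorization: Bearer $ANTHROPIC_API_KEY" \
    --output "$tmp" --write-out '%{http_code}') || {
    rm -f "$tmp"
    return 1
  }
  if [ "$http_status" = 200 ]; then # Assumed success status.
    mv "$tmp" "$dest"
  else
    # Show the error body (for example, file_expired), then discard it.
    cat "$tmp" >&2
    rm -f "$tmp"
    return 1
  fi
}
```

With this approach, an existing file at the destination is replaced only after a complete, successful response.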

### Example

```bash
curl https://api.anthropic.com/v1/files/$FILE_ID/content \
    -H 'anthropic-version: 2026-10-21' \
    -H "Authorization: Bearer $ANTHROPIC_API_KEY" \
    --output /path/to/file
```

### Example (Claude Platform on AWS)

```bash
curl https://aws-external-anthropic.$AWS_REGION.api.aws/v1/files/$FILE_ID/content \
    -H 'anthropic-version: 2026-10-21' \
    --aws-sigv4 "aws:amz:$AWS_REGION:aws-external-anthropic" \
    --user "$AWS_ACCESS_KEY_ID:$AWS_SECRET_ACCESS_KEY" \
    -H "x-amz-security-token: $AWS_SESSION_TOKEN" \
    -H "anthropic-workspace-id: $ANTHROPIC_AWS_WORKSPACE_ID" \
    --output /path/to/file
```

### Example (Google Cloud, Anthropic managed)

```bash
curl https://claude.googleapis.com/v1/projects/$ANTHROPIC_GOOGLE_CLOUD_PROJECT/locations/global/workspaces/$ANTHROPIC_GOOGLE_CLOUD_WORKSPACE_ID/invoke/v1/files/$FILE_ID/content \
    -H 'anthropic-version: 2026-10-21' \
    -H "Authorization: Bearer $(gcloud auth application-default print-access-token)" \
    --output /path/to/file
```

### Example (Microsoft Foundry)

```bash
curl https://$ANTHROPIC_FOUNDRY_RESOURCE.services.ai.azure.com/anthropic/v1/files/$FILE_ID/content \
    -H 'anthropic-version: 2026-10-21' \
    -H "api-key: $ANTHROPIC_FOUNDRY_API_KEY" \
    --output /path/to/file
```

## Get File Metadata

**GET** `/v1/files/{file_id}`

Retrieves the metadata for a single file.

### Path parameters

- `file_id: string`

  ID of the File.

### Headers

- `"anthropic-version": optional string`

  The version of the Claude API you want to use.

  Read more in [versioning and version history](https://platform.claude.com/docs/en/api/versioning?sdk=http).

- `"anthropic-workspace-id": optional string`

  Optional header to select the Workspace for this request. The value is a Workspace ID (for example, `wrkspc_011CZkZaBF1tNoB5wlCeusgy`).

  Only needed for credentials that can act on more than one Workspace. A credential that belongs to a specific Workspace may omit it; if sent, it must match that Workspace.

### Returns

- `FileMetadata object`

  - `type: "file"`

    Object type.

    For files, this is always `"file"`.

  - `id: string`

    Unique object identifier.

    The format and length of IDs may change over time.

  - `created_at: string`

    RFC 3339 datetime string representing when the file was created.

    format: date-time

  - `filename: string`

    Original filename of the uploaded file.

    minLength: 1, maxLength: 500

  - `mime_type: string`

    MIME type of the file.

    minLength: 1, maxLength: 255

  - `size_bytes: number`

    Size of the file in bytes.

    minimum: 0

  - `downloadable: optional boolean`

    Whether the file can be downloaded.

    default: false

  - `expires_at: optional string or null`

    RFC 3339 datetime string representing when the file will expire and become unavailable for download. Null if the file does not expire. For files uploaded with `expires_in_seconds`, this is the upload time plus that value.

    format: date-time
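
Metadata can be used to check `downloadable` before requesting a file's content. A minimal sketch follows, treating an absent field as its default of `false`. The function name `is_downloadable` and its exit codes are hypothetical, and the `grep` pattern assumes the key and value share a line.

```bash
# Hypothetical helper: exit 0 if downloadable, 1 if not, 2 if the request failed.
is_downloadable() {
  local body
  body=$(curl -sS --fail "https://api.anthropic.com/v1/files/$1" \
    -H 'anthropic-version: 2026-10-21' \
    -H "Authorization: Bearer $ANTHROPIC_API_KEY") || return 2
  # An absent field does not match, which agrees with the default of false.
  # Assumes the key and its value are on the same line.
  printf '%s\n' "$body" | grep -Eq '"downloadable"[[:space:]]*:[[:space:]]*true'
}
```

This check ignores `expires_at`, so a later download can still fail with `file_expired`.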

### Errors

In addition to the codes below, any method can return the general [HTTP errors](https://platform.claude.com/docs/en/api/errors?sdk=http).

Each code below is the value of `error.details.error_code` in the response body.

- `claude_code_key_creator_not_member` (HTTP status 400)

  The API key belongs to the Claude Code workspace, and the user who created it is no longer a member of the organization or of that workspace.

- `cmek_key_disabled` (HTTP status 400)

  The workspace's customer-managed encryption key is disabled or revoked. Re-enable the key, then retry.

- `cmek_key_network_blocked` (HTTP status 400)

  The key management service's network access controls blocked the request to the workspace's customer-managed encryption key. The key itself may be healthy.

- `organization_on_hold` (HTTP status 400)

  Anthropic has disabled the organization for trust and safety reasons. An organization disabled for any other reason, such as billing, does not get this code. `appeal_url`, when present, is where the organization can appeal.

### Example

```bash
curl https://api.anthropic.com/v1/files/$FILE_ID \
    -H 'anthropic-version: 2026-10-21' \
    -H "Authorization: Bearer $ANTHROPIC_API_KEY"
```

#### Response (200)

```json
{
  "id": "file_011CNha8iCJcU1wXNR6q4V8w",
  "created_at": "2025-04-15T18:37:24.100435Z",
  "filename": "document.pdf",
  "mime_type": "application/pdf",
  "size_bytes": 102400,
  "type": "file",
  "downloadable": false,
  "expires_at": "2025-05-15T18:37:24.100435Z"
}
```

### Example (Claude Platform on AWS)

```bash
curl https://aws-external-anthropic.$AWS_REGION.api.aws/v1/files/$FILE_ID \
    -H 'anthropic-version: 2026-10-21' \
    --aws-sigv4 "aws:amz:$AWS_REGION:aws-external-anthropic" \
    --user "$AWS_ACCESS_KEY_ID:$AWS_SECRET_ACCESS_KEY" \
    -H "x-amz-security-token: $AWS_SESSION_TOKEN" \
    -H "anthropic-workspace-id: $ANTHROPIC_AWS_WORKSPACE_ID"
```

### Example (Google Cloud, Anthropic managed)

```bash
curl https://claude.googleapis.com/v1/projects/$ANTHROPIC_GOOGLE_CLOUD_PROJECT/locations/global/workspaces/$ANTHROPIC_GOOGLE_CLOUD_WORKSPACE_ID/invoke/v1/files/$FILE_ID \
    -H 'anthropic-version: 2026-10-21' \
    -H "Authorization: Bearer $(gcloud auth application-default print-access-token)"
```

### Example (Microsoft Foundry)

```bash
curl https://$ANTHROPIC_FOUNDRY_RESOURCE.services.ai.azure.com/anthropic/v1/files/$FILE_ID \
    -H 'anthropic-version: 2026-10-21' \
    -H "api-key: $ANTHROPIC_FOUNDRY_API_KEY"
```

## Delete File

**DELETE** `/v1/files/{file_id}`

Deletes a file and returns the ID of the deleted file.

### Path parameters

- `file_id: string`

  ID of the File.

### Headers

- `"anthropic-version": optional string`

  The version of the Claude API you want to use.

  Read more in [versioning and version history](https://platform.claude.com/docs/en/api/versioning?sdk=http).

- `"anthropic-workspace-id": optional string`

  Optional header to select the Workspace for this request. The value is a Workspace ID (for example, `wrkspc_011CZkZaBF1tNoB5wlCeusgy`).

  Only needed for credentials that can act on more than one Workspace. A credential that belongs to a specific Workspace may omit it; if sent, it must match that Workspace.

### Returns

- `DeletedFile object`

  - `type: optional "file_deleted"`

    Deleted object type.

    For file deletion, this is always `"file_deleted"`.

    default: file_deleted

  - `id: string`

    ID of the deleted file.
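
The endpoint takes one `file_id` per request, so removing several files (for example, to free storage quota) means looping. This sketch relies on the HTTP status rather than the optional `type` field; the function name `delete_files` is hypothetical.

```bash
# Hypothetical helper: delete each given file ID, continuing past failures.
delete_files() {
  local id failures=0
  for id in "$@"; do
    # --fail makes curl exit non-zero on HTTP status 400 and above.
    if curl -sS --fail -X DELETE "https://api.anthropic.com/v1/files/$id" \
      -H 'anthropic-version: 2026-10-21' \
      -H "Authorization: Bearer $ANTHROPIC_API_KEY" \
      --output /dev/null; then
      echo "deleted $id"
    else
      echo "failed to delete $id" >&2
      failures=$((failures + 1))
    fi
  done
  # Succeed only if every deletion succeeded.
  [ "$failures" -eq 0 ]
}
```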

### Errors

In addition to the codes below, any method can return the general [HTTP errors](https://platform.claude.com/docs/en/api/errors?sdk=http).

Each code below is the value of `error.details.error_code` in the response body.

- `claude_code_key_creator_not_member` (HTTP status 400)

  The API key belongs to the Claude Code workspace, and the user who created it is no longer a member of the organization or of that workspace.

- `cmek_key_disabled` (HTTP status 400)

  The workspace's customer-managed encryption key is disabled or revoked. Re-enable the key, then retry.

- `cmek_key_network_blocked` (HTTP status 400)

  The key management service's network access controls blocked the request to the workspace's customer-managed encryption key. The key itself may be healthy.

- `organization_on_hold` (HTTP status 400)

  Anthropic has disabled the organization for trust and safety reasons. An organization disabled for any other reason, such as billing, does not get this code. `appeal_url`, when present, is where the organization can appeal.

### Example

```bash
curl https://api.anthropic.com/v1/files/$FILE_ID \
    -X DELETE \
    -H 'anthropic-version: 2026-10-21' \
    -H "Authorization: Bearer $ANTHROPIC_API_KEY"
```

#### Response (200)

```json
{
  "id": "file_011CNha8iCJcU1wXNR6q4V8w",
  "type": "file_deleted"
}
```

### Example (Claude Platform on AWS)

```bash
curl https://aws-external-anthropic.$AWS_REGION.api.aws/v1/files/$FILE_ID \
    -X DELETE \
    -H 'anthropic-version: 2026-10-21' \
    --aws-sigv4 "aws:amz:$AWS_REGION:aws-external-anthropic" \
    --user "$AWS_ACCESS_KEY_ID:$AWS_SECRET_ACCESS_KEY" \
    -H "x-amz-security-token: $AWS_SESSION_TOKEN" \
    -H "anthropic-workspace-id: $ANTHROPIC_AWS_WORKSPACE_ID"
```

### Example (Google Cloud, Anthropic managed)

```bash
curl https://claude.googleapis.com/v1/projects/$ANTHROPIC_GOOGLE_CLOUD_PROJECT/locations/global/workspaces/$ANTHROPIC_GOOGLE_CLOUD_WORKSPACE_ID/invoke/v1/files/$FILE_ID \
    -X DELETE \
    -H 'anthropic-version: 2026-10-21' \
    -H "Authorization: Bearer $(gcloud auth application-default print-access-token)"
```

### Example (Microsoft Foundry)

```bash
curl https://$ANTHROPIC_FOUNDRY_RESOURCE.services.ai.azure.com/anthropic/v1/files/$FILE_ID \
    -X DELETE \
    -H 'anthropic-version: 2026-10-21' \
    -H "api-key: $ANTHROPIC_FOUNDRY_API_KEY"
```

## Domain types

### Deleted File

- `DeletedFile object`

  - `type: optional "file_deleted"`

    Deleted object type.

    For file deletion, this is always `"file_deleted"`.

    default: file_deleted

  - `id: string`

    ID of the deleted file.

### File Expired Error Details

- `FileExpiredErrorDetails object`

  - `error_code: "file_expired"`

### File Metadata

- `FileMetadata object`

  - `type: "file"`

    Object type.

    For files, this is always `"file"`.

  - `id: string`

    Unique object identifier.

    The format and length of IDs may change over time.

  - `created_at: string`

    RFC 3339 datetime string representing when the file was created.

    format: date-time

  - `filename: string`

    Original filename of the uploaded file.

    minLength: 1, maxLength: 500

  - `mime_type: string`

    MIME type of the file.

    minLength: 1, maxLength: 255

  - `size_bytes: number`

    Size of the file in bytes.

    minimum: 0

  - `downloadable: optional boolean`

    Whether the file can be downloaded.

    default: false

  - `expires_at: optional string or null`

    RFC 3339 datetime string representing when the file will expire and become unavailable for download. Null if the file does not expire. For files uploaded with `expires_in_seconds`, this is the upload time plus that value.

    format: date-time

### File Not Downloadable Error Details

- `FileNotDownloadableErrorDetails object`

  - `error_code: "file_not_downloadable"`

### Storage Quota Exceeded Error Details

- `StorageQuotaExceededErrorDetails object`

  - `error_code: "storage_quota_exceeded"`

## Errors

### file_not_downloadable

HTTP status 400

- `error_code: "file_not_downloadable"`

  The file has `downloadable: false`. Only files generated by a tool, such as the code execution tool, can be downloaded.

  - `details: FileNotDownloadableErrorDetails`

    - `error_code: "file_not_downloadable"`

### storage_quota_exceeded

HTTP status 400

- `error_code: "storage_quota_exceeded"`

  The organization's file storage quota is exhausted. Delete files to free up space, then retry the upload.

  - `details: StorageQuotaExceededErrorDetails`

    - `error_code: "storage_quota_exceeded"`

### file_expired

HTTP status 404

- `error_code: "file_expired"`

  The file's `expires_at` has passed, so its content is no longer available.

  - `details: FileExpiredErrorDetails`

    - `error_code: "file_expired"`